---
title: Academy
url: https://platform.claude.com/docs/en/api/beta/organization/academy
---

# Academy

## Academy › Enrollments

### List Academy Enrollments

**GET** `/v1/organizations/academy/enrollments`

List the Academy Enrollments of the organization's members. Each one shows a member's progress in one Claude Academy course.

The list includes only current members' enrollments that count toward the organization. An enrollment usually counts toward the organization that the member was signed in to when they enrolled. An enrollment can leave the list without notice, such as when a member leaves the organization or deletes their Claude Academy data.

**Accepted credentials:** an Admin API key with the `read:academy` scope.

This endpoint is available to Claude Enterprise organizations only. It is not available to Claude Platform (Claude Console) organizations, or to organizations with HIPAA readiness enabled.
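
Because an enrollment can leave the list without notice, one way to detect removals is to compare two complete snapshots of enrollment IDs. This is a minimal sketch, assuming you save each snapshot as a file with one `id` per line. The function name `removed_enrollments` is hypothetical.

```bash
# Hypothetical helper: print IDs that are in the previous snapshot ($1)
# but missing from the current snapshot ($2).
# Assumption: each file holds one enrollment `id` per line, from a full listing.
removed_enrollments() {
  # -F: literal strings, -x: whole-line match, -v: print lines that do not match.
  # grep exits with 1 when it prints nothing, which is not an error here.
  grep -Fxv -f "$2" "$1" || [ $? -eq 1 ]
}

# Usage (hypothetical file names):
#   removed_enrollments previous_ids.txt current_ids.txt
```

Both snapshots need to be unfiltered. An enrollment excluded by an `updated_at` filter would otherwise look like a removal.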

#### Query parameters

- `limit: optional number`

  Number of items to return per page.

  Defaults to `20`. Ranges from `1` to `1000`.

  default: 20, minimum: 1, maximum: 1000

- `order: optional "asc" or "desc"`

  Sort direction. Defaults to `desc`, newest first.

  default: desc

  - `"asc"`

  - `"desc"`

- `order_by: optional "created_at" or "updated_at"`

  Timestamp field to sort by. Defaults to `created_at`. Enrollments with the same timestamp are sorted by `id`.

  default: created_at

  - `"created_at"`

  - `"updated_at"`

- `page: optional string`

  Optionally set to the `next_page` token from the previous response.

  minLength: 1, maxLength: 1024

- `"updated_at[gt]": optional string`

  Return enrollments whose `updated_at` is later than this RFC 3339 timestamp. Also set `order_by=updated_at`. You can combine `[gte]`, `[gt]`, `[lte]`, and `[lt]`. `[gte]` and `[gt]` also return enrollments updated slightly before the timestamp.

  format: date-time

- `"updated_at[gte]": optional string`

  Return enrollments whose `updated_at` is equal to or later than this RFC 3339 timestamp. Also set `order_by=updated_at`. You can combine `[gte]`, `[gt]`, `[lte]`, and `[lt]`. `[gte]` and `[gt]` also return enrollments updated slightly before the timestamp.

  format: date-time

- `"updated_at[lt]": optional string`

  Return enrollments whose `updated_at` is earlier than this RFC 3339 timestamp. Also set `order_by=updated_at`. You can combine `[gte]`, `[gt]`, `[lte]`, and `[lt]`. `[gte]` and `[gt]` also return enrollments updated slightly before the timestamp.

  format: date-time

- `"updated_at[lte]": optional string`

  Return enrollments whose `updated_at` is equal to or earlier than this RFC 3339 timestamp. Also set `order_by=updated_at`. You can combine `[gte]`, `[gt]`, `[lte]`, and `[lt]`. `[gte]` and `[gt]` also return enrollments updated slightly before the timestamp.

  format: date-time
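
The parameters above can be combined to fetch only recently updated enrollments. This is a minimal sketch of a single request, assuming `ANTHROPIC_API_KEY` holds an Admin API key with the `read:academy` scope. The function name `list_updated_since` is hypothetical.

```bash
# Hypothetical helper: request the first page of enrollments updated at or
# after the RFC 3339 timestamp in $1, oldest change first.
# Assumption: ANTHROPIC_API_KEY holds an Admin API key with `read:academy`.
list_updated_since() {
  # --get sends the data as a query string. --data-urlencode encodes only the
  # value, so the brackets in `updated_at[gte]` are pre-encoded as %5B and %5D.
  curl --get --silent --show-error --fail \
    https://api.anthropic.com/v1/organizations/academy/enrollments \
    -H 'anthropic-version: 2026-10-21' \
    -H "Authorization: Bearer $ANTHROPIC_API_KEY" \
    --data-urlencode 'order_by=updated_at' \
    --data-urlencode 'order=asc' \
    --data-urlencode 'limit=1000' \
    --data-urlencode "updated_at%5Bgte%5D=$1"
}

# Usage:
#   list_updated_since '2026-12-01T00:00:00Z'
```

Encoding the value matters for timestamps with an offset such as `+02:00`, because a raw `+` in a query string is commonly decoded as a space. Since `[gte]` also returns enrollments updated slightly before the timestamp, repeated calls can return the same enrollment twice, so store results keyed by `id`.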

#### Headers

- `"anthropic-version": optional string`

  The version of the Claude API you want to use.

  Read more about [versioning and our version history](https://platform.claude.com/docs/en/api/versioning?sdk=http).

- `"anthropic-beta": optional array of AnthropicBeta`

  Optional header to specify the beta version(s) you want to use.

  - `string`

  - `"computer-use-2024-10-22"`

  - `"computer-use-2025-01-24"`

  - `"output-128k-2025-02-19"`

  - `"mcp-client-2025-04-04"`

  - `"mcp-client-2025-11-20"`

  - `"dev-full-thinking-2025-05-14"`

  - `"interleaved-thinking-2025-05-14"`

  - `"code-execution-2025-05-22"`

  - `"context-1m-2025-08-07"`

  - `"context-management-2025-06-27"`

  - `"model-context-window-exceeded-2025-08-26"`

  - `"fast-mode-2026-02-01"`

  - `"output-300k-2026-03-24"`

  - `"user-profiles-2026-03-24"`

  - `"user-profiles-2026-08-18"`

  - `"user-profiles-2026-09-04"`

  - `"advisor-tool-2026-03-01"`

  - `"managed-agents-2026-04-01"`

  - `"dreaming-2026-04-21"`

  - `"thinking-token-count-2026-05-13"`

  - `"server-side-fallback-2026-06-01"`

  - `"server-side-fallback-2026-07-01"`

  - `"fallback-credit-2026-06-01"`

  - `"fallback-credit-2026-07-01"`

  - `"agent-memory-2026-07-22"`

  - `"mid-conversation-tool-changes-2026-07-01"`

  - `"compact-2026-01-12"`

  - `"computer-use-2025-11-24"`

  - `"mcp-tunnels-2026-06-22"`

  - `"structured-outputs-2025-11-13"`

  - `"task-budgets-2026-03-13"`

  - `"thinking-display-updates-2026-08-18"`

  - `"mid-conversation-output-config-2026-07-01"`

  - `"thinking-binding-controls-2026-08-01"`

  - `"mid-conversation-system-clear-at-2026-08-21"`

  - `"compact-2026-09-04"`

  - `"inline-tools-2026-09-15"`

  - `"mcp-client-2026-09-15"`

  - `"ce-plugins-2026-09-01"`

  - `"spend-limit-reads-2026-09-26"`

  - `"telemetry-destinations-2026-08-11"`

  - `"webhooks-2026-10-07"`

  - `"admin-user-sign-out-2026-10-08"`

  - `"message-threads-2026-08-12"`

  - `"analytics-usage-cost-2026-08-24"`

  - `"experimental-claude-tag-2026-10-21"`

  - `"admin-ip-allowlist-2026-10-22"`

  - `"ce-claude-code-managed-settings-2026-10-06"`

  - `"ce-connectors-2026-09-16"`

  - `"ce-project-tags-2026-10-09"`

  - `"efs-2026-10-01"`

  - `"google-managed-data-controls-2026-09-01"`

  - `"mcp-client-2026-11-21"`

  - `"platform-efs-attestation-2026-11-05"`

  - `"resumption-2026-10-08"`

  - `"thinking-display-titles-2026-12-01"`

  - `"user-profiles-billing-2026-10-01"`
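
To send more than one beta version, a minimal sketch can join the names into a single `anthropic-beta` header, assuming the values are separated by commas. The function name `beta_header` and the values `beta-one` and `beta-two` are hypothetical.

```bash
# Hypothetical helper: build an `anthropic-beta` header from its arguments.
# Assumption: multiple beta names go in one header, separated by commas.
beta_header() {
  # The subshell keeps the IFS change local; "$*" joins arguments with IFS.
  (
    IFS=,
    printf 'anthropic-beta: %s\n' "$*"
  )
}

# Usage with hypothetical beta names, as an extra curl argument:
#   -H "$(beta_header beta-one beta-two)"
```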

#### Returns

- `data: array of BetaAcademyEnrollment`

  - `type: "academy_enrollment"`

    default: academy_enrollment

  - `id: string`

    Tagged ID of the enrollment (`acen_` prefix).

  - `actor: BetaAcademyEnrollmentActor`

    The member whose enrollment this is. Check `type` before reading the other fields, because new types may be added.

    - `BetaAcademyEnrollmentUserActor object`

      The member whose enrollment this is.

      - `type: "user_actor"`

        default: user_actor

      - `email_address: string or null`

        The member's email address; null if they have no verified one.

      - `user_id: string`

        Tagged ID of the user (`user_` prefix).

  - `badge_issued_at: string or null`

    RFC 3339 timestamp of when the member's badge for the course was issued; null while the member has no badge.

    format: date-time

  - `course_id: string`

    ID of the course (`acco_` prefix).

  - `course_title: string or null`

    The course's current title, in English; null when the course is no longer offered to the organization.

  - `created_at: string`

    RFC 3339 timestamp of when the member first enrolled.

    format: date-time

  - `status: BetaAcademyEnrollmentStatus`

    The member's progress in the course. Treat any `type` that you do not recognize as not completed.

    - `BetaAcademyEnrollmentEnrolledStatus object`

      The member has enrolled.

      - `type: "enrolled"`

        default: enrolled

    - `BetaAcademyEnrollmentInProgressStatus object`

      The member has started a lesson.

      - `type: "in_progress"`

        default: in_progress

    - `BetaAcademyEnrollmentCompletedStatus object`

      The member has completed the course.

      - `type: "completed"`

        default: completed

      - `completed_at: string or null`

        RFC 3339 timestamp of when the member completed the course; null when the date is not known.

        format: date-time

    - `BetaAcademyEnrollmentWithdrawnStatus object`

      The member has withdrawn from the course.

      - `type: "withdrawn"`

        default: withdrawn

  - `updated_at: string`

    RFC 3339 timestamp of the most recent of these events: Claude Academy recorded the enrollment, `status` or `badge_issued_at` changed, or the member moved the enrollment to this organization.

    format: date-time

- `next_page: string or null`

  Token to provide as `page` in the next request to retrieve the next page of data.
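
The `actor` and `status` rules above can be sketched as a filter over one response body. This is a minimal sketch, assuming `jq` is installed. The function name `summarize_enrollments` and the labels `unknown_actor` and `not_completed` are hypothetical.

```bash
# Hypothetical helper: read one response body on stdin and print one
# tab-separated row per enrollment: id, user, course, completion.
# Assumption: jq is installed. The fallback labels are illustrative only.
summarize_enrollments() {
  jq -r '
    .data[]
    | [
        .id,
        # Check actor.type before reading the type-specific fields.
        (if .actor.type == "user_actor" then .actor.user_id else "unknown_actor" end),
        # course_title is null when the course is no longer offered.
        (.course_title // .course_id),
        # Any other status type, recognized or not, counts as not completed.
        (if .status.type == "completed" then "completed" else "not_completed" end)
      ]
    | @tsv
  '
}

# Usage (hypothetical file name):
#   summarize_enrollments < response.json
```

The filter tests `status.type` rather than `completed_at`, because `completed_at` can be null even for a completed enrollment.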

#### Example

```bash
# ANTHROPIC_API_KEY must hold an Admin API key with the `read:academy` scope.
curl https://api.anthropic.com/v1/organizations/academy/enrollments \
    -H 'anthropic-version: 2026-10-21' \
    -H "Authorization: Bearer $ANTHROPIC_API_KEY"
```

##### Response (200)

```json
{
  "data": [
    {
      "id": "acen_01HXYZABCDEFGH",
      "actor": {
        "email_address": "user@example.com",
        "type": "user_actor",
        "user_id": "user_01WxYzAbCdEfGhJkMnPqRsTu"
      },
      "badge_issued_at": "2026-12-08T18:04:10Z",
      "course_id": "acco_tk9do23ky8ac",
      "course_title": "Claude Code 101",
      "created_at": "2026-12-03T16:20:00Z",
      "status": {
        "type": "enrolled"
      },
      "type": "academy_enrollment",
      "updated_at": "2026-12-08T18:04:10Z"
    }
  ],
  "next_page": "next_page"
}
```
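
To retrieve every enrollment, pass each response's `next_page` token back as `page`. This is a minimal sketch, assuming `jq` is installed and that a null `next_page` marks the last page. The function name `list_all_enrollments` is hypothetical.

```bash
# Hypothetical helper: print every enrollment as one compact JSON object per line.
# Assumptions: jq is installed, ANTHROPIC_API_KEY holds an Admin API key with
# `read:academy`, and a null `next_page` marks the last page.
list_all_enrollments() {
  local page='' body=''
  while :; do
    # Build the query arguments; `page` is omitted on the first request.
    set -- --data-urlencode 'limit=1000'
    if [ -n "$page" ]; then
      set -- "$@" --data-urlencode "page=$page"
    fi

    # --fail makes curl exit non-zero on HTTP errors, which stops the loop.
    body=$(curl --get --silent --show-error --fail \
      https://api.anthropic.com/v1/organizations/academy/enrollments \
      -H 'anthropic-version: 2026-10-21' \
      -H "Authorization: Bearer $ANTHROPIC_API_KEY" \
      "$@") || return 1

    printf '%s\n' "$body" | jq -c '.data[]'

    # `// empty` turns a null token into an empty string.
    page=$(printf '%s\n' "$body" | jq -r '.next_page // empty')
    [ -n "$page" ] || break
  done
}

# Usage (hypothetical file name):
#   list_all_enrollments > enrollments.jsonl
```

Setting `limit` to its maximum of `1000` keeps the number of requests low.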