---
title: Acknowledge Work
url: https://platform.claude.com/docs/en/api/beta/environments/work/ack
---

# Acknowledge Work

**POST** `/v1/environments/{environment_id}/work/{work_id}/ack`

Note: the pre-built environment worker provided in the SDKs and CLI calls these endpoints automatically to orchestrate sessions with self-hosted sandbox environments. They are documented here for reference; you do not need to call them directly.

Acknowledge receipt of a work item. This moves the item from `queued` to `starting` and removes it from the queue.
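
The effect of an acknowledgment can be pictured with a small local model. This is a minimal sketch, not the server's logic: the `queue` variable, the `ack_local` helper, and the work IDs are hypothetical.

```bash
# Hypothetical in-memory queue: a space-separated list of work IDs.
queue="work_a work_b"

# Hypothetical helper: remove a work ID from the queue and report its new state.
ack_local() {
  remaining=""
  for id in $queue; do
    if [ "$id" != "$1" ]; then
      # Keep every other ID, separated by single spaces.
      remaining="$remaining${remaining:+ }$id"
    fi
  done
  queue=$remaining
  echo "$1 starting"
}

ack_local work_a        # prints: work_a starting
echo "queue: $queue"    # prints: queue: work_b
```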

## Path parameters

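- `environment_id: string`

  Identifier of the environment the work item belongs to (e.g., `env_...`)

- `work_id: string`

  Identifier of the work item to acknowledge (e.g., `work_...`)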
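
Both parameters are substituted directly into the request path. A minimal sketch of building the URL, assuming the IDs contain only URL-safe characters; the `ack_url` helper and the IDs `env_example` and `work_example` are hypothetical.

```bash
# Hypothetical helper: print the ack URL for a base URL, environment ID, and work ID.
# Assumption: both IDs are already URL-safe, so no percent-encoding is applied.
ack_url() {
  if [ -z "$2" ] || [ -z "$3" ]; then
    # An empty ID would produce a malformed path, so fail early.
    echo "environment_id and work_id are required" >&2
    return 1
  fi
  printf '%s/v1/environments/%s/work/%s/ack\n' "$1" "$2" "$3"
}

# Hypothetical IDs, for illustration only.
ack_url https://api.anthropic.com env_example work_example
# prints: https://api.anthropic.com/v1/environments/env_example/work/work_example/ack
```

Taking the base URL as an argument lets the same helper serve the AWS and Google Cloud endpoints, which put a different prefix in front of the same `/v1/environments/...` path.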

## Headers

- `"anthropic-version": optional string`

  The version of the Claude API you want to use.

  For details, see [versioning and version history](https://platform.claude.com/docs/en/api/versioning?sdk=http).

- `"anthropic-beta": optional array of AnthropicBeta`

  The beta version(s) you want to use.

  - `string`

  - `"computer-use-2024-10-22"`

  - `"computer-use-2025-01-24"`

  - `"output-128k-2025-02-19"`

  - `"mcp-client-2025-04-04"`

  - `"mcp-client-2025-11-20"`

  - `"dev-full-thinking-2025-05-14"`

  - `"interleaved-thinking-2025-05-14"`

  - `"code-execution-2025-05-22"`

  - `"context-1m-2025-08-07"`

  - `"context-management-2025-06-27"`

  - `"model-context-window-exceeded-2025-08-26"`

  - `"fast-mode-2026-02-01"`

  - `"output-300k-2026-03-24"`

  - `"user-profiles-2026-03-24"`

  - `"user-profiles-2026-08-18"`

  - `"user-profiles-2026-09-04"`

  - `"advisor-tool-2026-03-01"`

  - `"managed-agents-2026-04-01"`

  - `"dreaming-2026-04-21"`

  - `"thinking-token-count-2026-05-13"`

  - `"server-side-fallback-2026-06-01"`

  - `"server-side-fallback-2026-07-01"`

  - `"fallback-credit-2026-06-01"`

  - `"fallback-credit-2026-07-01"`

  - `"agent-memory-2026-07-22"`

  - `"mid-conversation-tool-changes-2026-07-01"`

  - `"compact-2026-01-12"`

  - `"computer-use-2025-11-24"`

  - `"mcp-tunnels-2026-06-22"`

  - `"structured-outputs-2025-11-13"`

  - `"task-budgets-2026-03-13"`

  - `"thinking-display-updates-2026-08-18"`

  - `"mid-conversation-output-config-2026-07-01"`

  - `"thinking-binding-controls-2026-08-01"`

  - `"mid-conversation-system-clear-at-2026-08-21"`

  - `"compact-2026-09-04"`

  - `"inline-tools-2026-09-15"`

  - `"mcp-client-2026-09-15"`

  - `"ce-plugins-2026-09-01"`

  - `"spend-limit-reads-2026-09-26"`

  - `"telemetry-destinations-2026-08-11"`

  - `"webhooks-2026-10-07"`

  - `"admin-user-sign-out-2026-10-08"`

  - `"message-threads-2026-08-12"`

  - `"analytics-usage-cost-2026-08-24"`

  - `"experimental-claude-tag-2026-10-21"`

  - `"admin-ip-allowlist-2026-10-22"`

  - `"ce-claude-code-managed-settings-2026-10-06"`

  - `"ce-connectors-2026-09-16"`

  - `"ce-project-tags-2026-10-09"`

  - `"efs-2026-10-01"`

  - `"google-managed-data-controls-2026-09-01"`

  - `"mcp-client-2026-11-21"`

  - `"platform-efs-attestation-2026-11-05"`

  - `"resumption-2026-10-08"`

  - `"thinking-display-titles-2026-12-01"`

  - `"user-profiles-billing-2026-10-01"`
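
Because `anthropic-beta` is an array, several values may need to travel in one request. A minimal sketch, assuming multiple values are sent as a single comma-separated header; the `beta_header` helper is hypothetical, and the two values are paired only for illustration.

```bash
# Hypothetical helper: join beta names into one anthropic-beta header line.
# Assumption: multiple values are comma-separated within a single header.
beta_header() {
  # The subshell keeps the IFS change local; "$*" joins arguments using IFS.
  ( IFS=,; printf 'anthropic-beta: %s\n' "$*" )
}

beta_header managed-agents-2026-04-01 agent-memory-2026-07-22
# prints: anthropic-beta: managed-agents-2026-04-01,agent-memory-2026-07-22
```

The result can be passed to curl as `-H "$(beta_header managed-agents-2026-04-01)"`.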

## Returns

- `BetaSelfHostedWork object`

  Work resource representing a unit of work in a self-hosted environment.

  Work items are queued when sessions are created or when long-dormant sessions
  receive new messages. The environment worker polls for work to execute in a
  self-hosted sandbox.

  - `type: "work"`

    The type of object (always `work`)

    default: `work`

  - `id: string`

    Work identifier (e.g., `work_...`)

  - `acknowledged_at: string or null`

    RFC 3339 timestamp when the work item was acknowledged and assigned to a self-hosted sandbox

  - `created_at: string`

    RFC 3339 timestamp when the work item was created

  - `data: BetaSessionWorkData`

    The work to be performed

    - `type: "session"`

      Type of work data

    - `id: string`

      Session identifier (e.g., `session_...`)

  - `environment_id: string`

    Identifier of the environment this work item belongs to (e.g., `env_...`)

  - `latest_heartbeat_at: string or null`

    RFC 3339 timestamp of the most recent heartbeat

  - `metadata: map[string]`

    User-provided metadata key-value pairs associated with this work item

  - `secret: string or null`

    Credential payload the environment worker uses to execute this work item. May be populated when polling for work; `null` on all other retrieval paths.

  - `started_at: string or null`

    RFC 3339 timestamp when work execution started

  - `state: "queued" or "starting" or "active" or 2 more`

    Current state of the work item

    - `"queued"`

    - `"starting"`

    - `"active"`

    - `"stopping"`

    - `"stopped"`

  - `stop_requested_at: string or null`

    RFC 3339 timestamp when a stop was requested

  - `stopped_at: string or null`

    RFC 3339 timestamp when work execution stopped

## Example

```bash
curl https://api.anthropic.com/v1/environments/$ENVIRONMENT_ID/work/$WORK_ID/ack \
    -X POST \
    -H 'Content-Length: 0' \
    -H 'anthropic-version: 2026-10-21' \
    -H 'anthropic-beta: managed-agents-2026-04-01' \
    -H "Authorization: Bearer $ANTHROPIC_API_KEY"
```

### Response (200)

```json
{
  "id": "id",
  "acknowledged_at": "acknowledged_at",
  "created_at": "created_at",
  "data": {
    "id": "id",
    "type": "session"
  },
  "environment_id": "environment_id",
  "latest_heartbeat_at": "latest_heartbeat_at",
  "metadata": {
    "foo": "string"
  },
  "secret": "secret",
  "started_at": "started_at",
  "state": "queued",
  "stop_requested_at": "stop_requested_at",
  "stopped_at": "stopped_at",
  "type": "work"
}
```
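
A script that calls this endpoint would likely want to confirm the 200 status before starting any work. A minimal sketch that wraps the curl request above; the `ack_work` helper and its output-file argument are hypothetical.

```bash
# Hypothetical helper. Usage: ack_work ENVIRONMENT_ID WORK_ID OUTPUT_FILE
# Saves the response body to OUTPUT_FILE and succeeds only on HTTP 200.
ack_work() {
  # -o writes the body to a file; -w prints only the status code to stdout.
  # A transport error makes curl exit non-zero, which returns early.
  http_code=$(curl -sS -o "$3" -w '%{http_code}' \
      "https://api.anthropic.com/v1/environments/$1/work/$2/ack" \
      -X POST \
      -H 'Content-Length: 0' \
      -H 'anthropic-version: 2026-10-21' \
      -H 'anthropic-beta: managed-agents-2026-04-01' \
      -H "Authorization: Bearer $ANTHROPIC_API_KEY") || return 1

  # Return non-zero unless the status is 200.
  if [ "$http_code" != "200" ]; then
    echo "ack failed: HTTP $http_code" >&2
    return 1
  fi
}
```

For example, `ack_work "$ENVIRONMENT_ID" "$WORK_ID" ack.json && jq -r .state ack.json` sends the request and, if `jq` is installed, prints the returned state.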

## Example (Claude Platform on AWS)

```bash
curl https://aws-external-anthropic.$AWS_REGION.api.aws/v1/environments/$ENVIRONMENT_ID/work/$WORK_ID/ack \
    -X POST \
    -H 'anthropic-version: 2026-10-21' \
    -H 'anthropic-beta: managed-agents-2026-04-01' \
    --aws-sigv4 "aws:amz:$AWS_REGION:aws-external-anthropic" \
    --user "$AWS_ACCESS_KEY_ID:$AWS_SECRET_ACCESS_KEY" \
    -H "x-amz-security-token: $AWS_SESSION_TOKEN" \
    -H "anthropic-workspace-id: $ANTHROPIC_AWS_WORKSPACE_ID"
```

## Example (Google Cloud, Anthropic managed)

```bash
curl https://claude.googleapis.com/v1/projects/$ANTHROPIC_GOOGLE_CLOUD_PROJECT/locations/global/workspaces/$ANTHROPIC_GOOGLE_CLOUD_WORKSPACE_ID/invoke/v1/environments/$ENVIRONMENT_ID/work/$WORK_ID/ack \
    -X POST \
    -H 'Content-Length: 0' \
    -H 'anthropic-version: 2026-10-21' \
    -H 'anthropic-beta: managed-agents-2026-04-01' \
    -H "Authorization: Bearer $(gcloud auth application-default print-access-token)"
```