---
title: Action URLs
url: https://platform.claude.com/docs/en/api/beta/user_profiles/action_urls
---

# Action URLs

## Create Action URL

**POST** `/v1/user_profiles/{user_profile_id}/action_urls`

Create a link that sends the profile's end customer to the Verification Portal.

See [Send an end customer a link to the Verification Portal](https://platform.claude.com/docs/en/manage-claude/user-profiles-verification-portal?sdk=http) for when to create the link and what the end customer sees.

### Path parameters

- `user_profile_id: string`

  The ID of the user profile the action is for (`uprof_...`).

### Headers

- `"anthropic-version": optional string`

  The version of the Claude API you want to use.

  Read more about [versioning and our version history](https://platform.claude.com/docs/en/api/versioning?sdk=http).

- `"anthropic-beta": optional array of AnthropicBeta`

  Optional header to specify the beta version(s) you want to use.

  - `string`

  - `"computer-use-2024-10-22"`

  - `"computer-use-2025-01-24"`

  - `"output-128k-2025-02-19"`

  - `"mcp-client-2025-04-04"`

  - `"mcp-client-2025-11-20"`

  - `"dev-full-thinking-2025-05-14"`

  - `"interleaved-thinking-2025-05-14"`

  - `"code-execution-2025-05-22"`

  - `"context-1m-2025-08-07"`

  - `"context-management-2025-06-27"`

  - `"model-context-window-exceeded-2025-08-26"`

  - `"fast-mode-2026-02-01"`

  - `"output-300k-2026-03-24"`

  - `"user-profiles-2026-03-24"`

  - `"user-profiles-2026-08-18"`

  - `"user-profiles-2026-09-04"`

  - `"advisor-tool-2026-03-01"`

  - `"managed-agents-2026-04-01"`

  - `"dreaming-2026-04-21"`

  - `"thinking-token-count-2026-05-13"`

  - `"server-side-fallback-2026-06-01"`

  - `"server-side-fallback-2026-07-01"`

  - `"fallback-credit-2026-06-01"`

  - `"fallback-credit-2026-07-01"`

  - `"agent-memory-2026-07-22"`

  - `"mid-conversation-tool-changes-2026-07-01"`

  - `"compact-2026-01-12"`

  - `"computer-use-2025-11-24"`

  - `"mcp-tunnels-2026-06-22"`

  - `"structured-outputs-2025-11-13"`

  - `"task-budgets-2026-03-13"`

  - `"thinking-display-updates-2026-08-18"`

  - `"mid-conversation-output-config-2026-07-01"`

  - `"thinking-binding-controls-2026-08-01"`

  - `"mid-conversation-system-clear-at-2026-08-21"`

  - `"compact-2026-09-04"`

  - `"inline-tools-2026-09-15"`

  - `"mcp-client-2026-09-15"`

  - `"ce-plugins-2026-09-01"`

  - `"spend-limit-reads-2026-09-26"`

  - `"telemetry-destinations-2026-08-11"`

  - `"webhooks-2026-10-07"`

  - `"admin-user-sign-out-2026-10-08"`

  - `"message-threads-2026-08-12"`

  - `"analytics-usage-cost-2026-08-24"`

  - `"experimental-claude-tag-2026-10-21"`

  - `"admin-ip-allowlist-2026-10-22"`

  - `"ce-claude-code-managed-settings-2026-10-06"`

  - `"ce-connectors-2026-09-16"`

  - `"ce-project-tags-2026-10-09"`

  - `"efs-2026-10-01"`

  - `"google-managed-data-controls-2026-09-01"`

  - `"mcp-client-2026-11-21"`

  - `"platform-efs-attestation-2026-11-05"`

  - `"resumption-2026-10-08"`

  - `"thinking-display-titles-2026-12-01"`

  - `"user-profiles-billing-2026-10-01"`

- `"anthropic-workspace-id": optional string`

  Optional header to select the Workspace for this request. The value is a Workspace ID (for example, `wrkspc_011CZkZaBF1tNoB5wlCeusgy`).

  This header is needed only for credentials that can act on more than one Workspace. A credential that belongs to a specific Workspace may omit it; if the header is sent, its value must match that Workspace.
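
The optional headers above can be assembled with a small shell function. This is a minimal sketch, assuming that several beta names go in one `anthropic-beta` header separated by commas. The `optional_headers` helper is hypothetical, and the two beta names in the call are taken from the list above only for illustration, since this page does not say which beta, if any, the endpoint requires.

```bash
# Hypothetical helper: prints one "name: value" header per line.
# Usage: optional_headers WORKSPACE_ID [BETA...]  (pass "" to omit the Workspace)
optional_headers() {
  local workspace_id="$1"
  shift

  # Only credentials that can act on more than one Workspace need this header.
  if [ -n "$workspace_id" ]; then
    printf 'anthropic-workspace-id: %s\n' "$workspace_id"
  fi

  # Assumption: multiple beta names are joined with commas in a single header.
  # The subshell keeps the IFS change from leaking to the caller.
  if [ "$#" -gt 0 ]; then
    (IFS=,; printf 'anthropic-beta: %s\n' "$*")
  fi
}

# Illustrative beta names; not a statement of what the endpoint requires.
optional_headers wrkspc_011CZkZaBF1tNoB5wlCeusgy \
    user-profiles-2026-09-04 user-profiles-billing-2026-10-01
```

Redirect the output to a file and pass it with `curl -H @file`, which curl 7.55.0 and later read as one header per line.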

### Body parameters

- `action: BetaUserProfileAction`

  The action taken by the person who opens the URL.

  - `BetaUserProfileEnrollEndUserAction object`

    The end user represented by the profile enrolls in a program.

    - `type: "enroll_end_user"`
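
The body nests the action under `action`, and `type` selects the variant. A minimal sketch of building it, assuming a hypothetical `action_body` helper that accepts only the `type` value listed above:

```bash
# Hypothetical helper: prints the JSON request body for an action type.
action_body() {
  case "$1" in
    enroll_end_user)
      printf '{"action":{"type":"%s"}}\n' "$1"
      ;;
    *)
      # Assumption: reject unlisted types locally instead of sending them.
      printf 'unknown action type: %s\n' "$1" >&2
      return 1
      ;;
  esac
}

action_body enroll_end_user
# {"action":{"type":"enroll_end_user"}}
```

Matching against a fixed list also means the value placed in the JSON never needs escaping.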

### Returns

- `BetaUserProfileActionURL object`

  A URL to give to the person who takes the requested action.

  - `type: "user_profile_action_url"`

    Object type. Always `user_profile_action_url`.

  - `expires_at: string`

    When the URL stops working, in RFC 3339 format.

    format: date-time

  - `url: string`

    The URL to give to the person who takes the action. Anyone who holds it can open it until `expires_at`, so share it only with that person.
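
Before sending a stored link, you can compare `expires_at` with the current time. This is a minimal sketch with a hypothetical `url_is_live` helper. It assumes the timestamp is in UTC with whole seconds (`YYYY-MM-DDTHH:MM:SSZ`); RFC 3339 also allows numeric offsets and fractional seconds, which the sketch rejects rather than misreads.

```bash
# Hypothetical helper: returns 0 if the URL has not expired, 1 if it has,
# and 2 if a timestamp is not in the assumed form.
# Usage: url_is_live EXPIRES_AT [NOW]  (NOW defaults to the current UTC time)
url_is_live() {
  local expires_at="$1"
  local now="${2:-$(date -u +%Y-%m-%dT%H:%M:%SZ)}"
  local ts

  # Assumption: both timestamps are UTC with whole seconds.
  for ts in "$expires_at" "$now"; do
    case "$ts" in
      [0-9][0-9][0-9][0-9]-[0-9][0-9]-[0-9][0-9]T[0-9][0-9]:[0-9][0-9]:[0-9][0-9]Z) ;;
      *)
        printf 'unsupported timestamp: %s\n' "$ts" >&2
        return 2
        ;;
    esac
  done

  # With separators removed, YYYYMMDDHHMMSS integers sort in time order.
  [ "$(printf '%s' "$now" | tr -cd '0-9')" -lt "$(printf '%s' "$expires_at" | tr -cd '0-9')" ]
}

if url_is_live 2026-03-15T10:15:00Z 2026-03-15T10:00:00Z; then
  echo "link is still valid"
else
  echo "create a new link"
fi
# link is still valid
```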

### Example

```bash
# Requires USER_PROFILE_ID and ANTHROPIC_API_KEY. Passing -d makes curl send a POST.
curl "https://api.anthropic.com/v1/user_profiles/$USER_PROFILE_ID/action_urls" \
    -H 'Content-Type: application/json' \
    -H 'anthropic-version: 2026-10-21' \
    -H "Authorization: Bearer $ANTHROPIC_API_KEY" \
    -d '{
          "action": {
            "type": "enroll_end_user"
          }
        }'
```

#### Response (200)

```json
{
  "expires_at": "2026-03-15T10:15:00Z",
  "type": "user_profile_action_url",
  "url": "https://platform.claude.com/user-profiles/enrollment/M3J0bGJxZ2ppMnptbnB1"
}
```
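
A script typically needs `url` and `expires_at` from this response. A minimal sketch of extracting them, using the sample response above and a hypothetical `json_string_field` helper. It assumes a flat object whose string values contain no escaped characters; a JSON parser such as `jq` is safer for anything else.

```bash
# Hypothetical helper: reads JSON on stdin and prints one string field.
# Assumption: flat object, no escaped characters in the value.
json_string_field() {
  sed -n "s/.*\"$1\"[[:space:]]*:[[:space:]]*\"\([^\"]*\)\".*/\1/p"
}

# The sample response from this page, in place of a live request.
response='{
  "expires_at": "2026-03-15T10:15:00Z",
  "type": "user_profile_action_url",
  "url": "https://platform.claude.com/user-profiles/enrollment/M3J0bGJxZ2ppMnptbnB1"
}'

object_type=$(printf '%s\n' "$response" | json_string_field type)

# Check the object type first so a different payload is not treated as a link.
if [ "$object_type" = "user_profile_action_url" ]; then
  url=$(printf '%s\n' "$response" | json_string_field url)
  expires_at=$(printf '%s\n' "$response" | json_string_field expires_at)
  echo "link expires at $expires_at"
fi
# link expires at 2026-03-15T10:15:00Z
```

The sketch keeps `url` in a variable and prints only the expiry, because anyone who reads the URL from a log could open it.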

### Example (Google Cloud, Anthropic managed)

```bash
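# Requires ANTHROPIC_GOOGLE_CLOUD_PROJECT, USER_PROFILE_ID, and gcloud application default credentials.
curl "https://claude.googleapis.com/v1/projects/$ANTHROPIC_GOOGLE_CLOUD_PROJECT/locations/global/claudeOrganization/invoke/v1/user_profiles/$USER_PROFILE_ID/action_urls" \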
    -H 'Content-Type: application/json' \
    -H 'anthropic-version: 2026-10-21' \
    -H "Authorization: Bearer $(gcloud auth application-default print-access-token)" \
    -d '{
          "action": {
            "type": "enroll_end_user"
          }
        }'
```
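
The two examples share the same path and body and differ in the base URL and the bearer token. A minimal sketch of selecting the URL for either one; the `action_urls_endpoint` helper, the `anthropic` and `gcp` labels, and the IDs `uprof_example` and `my-project` are hypothetical.

```bash
# Hypothetical helper: prints the endpoint URL for a platform.
# Usage: action_urls_endpoint anthropic|gcp USER_PROFILE_ID [GCP_PROJECT]
action_urls_endpoint() {
  local platform="$1" profile_id="$2" project="${3:-}" base

  # User profile IDs have the form uprof_...
  case "$profile_id" in
    uprof_?*) ;;
    *) printf 'not a user profile ID: %s\n' "$profile_id" >&2; return 1 ;;
  esac

  # The platform labels are hypothetical; the base URLs come from the examples.
  case "$platform" in
    anthropic)
      base="https://api.anthropic.com"
      ;;
    gcp)
      [ -n "$project" ] || { echo 'gcp requires a project' >&2; return 1; }
      base="https://claude.googleapis.com/v1/projects/$project/locations/global/claudeOrganization/invoke"
      ;;
    *)
      printf 'unknown platform: %s\n' "$platform" >&2
      return 1
      ;;
  esac

  printf '%s/v1/user_profiles/%s/action_urls\n' "$base" "$profile_id"
}

# Placeholder IDs.
action_urls_endpoint anthropic uprof_example
action_urls_endpoint gcp uprof_example my-project
```

Pair each URL with its own token: `$ANTHROPIC_API_KEY` for the first and the output of `gcloud auth application-default print-access-token` for the second.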

## Domain types

### Beta User Profile Action

- `BetaUserProfileAction = BetaUserProfileEnrollEndUserAction`

  The action taken by the person who opens the URL. The `type` field identifies the variant.

  - `BetaUserProfileEnrollEndUserAction object`

    The end user represented by the profile enrolls in a program.

    - `type: "enroll_end_user"`

### Beta User Profile Action URL

- `BetaUserProfileActionURL object`

  A URL to give to the person who takes the requested action.

  - `type: "user_profile_action_url"`

    Object type. Always `user_profile_action_url`.

  - `expires_at: string`

    When the URL stops working, in RFC 3339 format.

    format: date-time

  - `url: string`

    The URL to give to the person who takes the action. Anyone who holds it can open it until `expires_at`, so share it only with that person.

### Beta User Profile Enroll End User Action

- `BetaUserProfileEnrollEndUserAction object`

  The end user represented by the profile enrolls in a program.

  - `type: "enroll_end_user"`