---
title: Activate External Storage
url: https://platform.claude.com/docs/en/api/beta/organization/external_storage/activate
---

# Activate External Storage

**POST** `/v1/organizations/external_storage/{external_storage_id}/activate`

Verify pending External Storage and make it available. If the storage is
already available, active or draining, the endpoint returns it unchanged and
runs no check.
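
One way to read this behavior is as a small transition table. The sketch below is a local model, not an API call: the function `status_after_activate` and its `pass`/`fail` argument are hypothetical names used only for illustration.

```bash
# Hypothetical helper: models which status type the storage ends up in.
# $1 = current status type, $2 = verification outcome ("pass" or "fail").
status_after_activate() {
  case "$1" in
    pending_configuration)
      # Only pending storage is verified; a failed check changes nothing.
      if [ "$2" = pass ]; then echo available; else echo pending_configuration; fi
      ;;
    available | active | draining)
      # No check runs, so the outcome argument is ignored.
      echo "$1"
      ;;
    *)
      echo "unknown status: $1" >&2
      return 1
      ;;
  esac
}

status_after_activate pending_configuration pass  # available
status_after_activate draining fail               # draining
```

Under this model, repeating the call after a successful activation leaves the status as it was.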

## Path parameters

- `external_storage_id: string`

  The External Storage ID, which starts with `estrg_`. On Claude Platform on AWS, storage whose `provider_config.type` is `aws` uses its bucket ARN as its ID instead: `arn:<partition>:s3:::<bucket_name>`, where `<partition>` is the partition of the bucket's region.
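
A minimal sketch of building the ARN form of the ID from a region and a bucket name. The helper `bucket_arn` is hypothetical, and it assumes the bucket is in one of three partitions (`aws`, `aws-cn` or `aws-us-gov`); regions in other partitions would need their own cases.

```bash
# Hypothetical helper: prints arn:<partition>:s3:::<bucket_name>.
# $1 = bucket region, $2 = bucket name without s3://.
bucket_arn() {
  local partition
  case "$1" in
    cn-*) partition=aws-cn ;;          # China regions
    us-gov-*) partition=aws-us-gov ;;  # GovCloud (US) regions
    *) partition=aws ;;                # Assumption: any other region is commercial
  esac
  printf 'arn:%s:s3:::%s\n' "$partition" "$2"
}

EXTERNAL_STORAGE_ID=$(bucket_arn us-east-1 acme-safety-retention)
echo "$EXTERNAL_STORAGE_ID"  # arn:aws:s3:::acme-safety-retention
```

When you already have a response for the storage, reusing its `id` is simpler than rebuilding the ARN.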

## Headers

- `"anthropic-version": optional string`

  The version of the Claude API you want to use.

  Read more about [versioning and our version history](https://platform.claude.com/docs/en/api/versioning?sdk=http).

- `"anthropic-beta": array of AnthropicBeta`

  This endpoint is in beta: requests must send `efs-2026-10-01` in this header.

  - `string`

  - `"computer-use-2024-10-22"`

  - `"computer-use-2025-01-24"`

  - `"output-128k-2025-02-19"`

  - `"mcp-client-2025-04-04"`

  - `"mcp-client-2025-11-20"`

  - `"dev-full-thinking-2025-05-14"`

  - `"interleaved-thinking-2025-05-14"`

  - `"code-execution-2025-05-22"`

  - `"context-1m-2025-08-07"`

  - `"context-management-2025-06-27"`

  - `"model-context-window-exceeded-2025-08-26"`

  - `"fast-mode-2026-02-01"`

  - `"output-300k-2026-03-24"`

  - `"user-profiles-2026-03-24"`

  - `"user-profiles-2026-08-18"`

  - `"user-profiles-2026-09-04"`

  - `"advisor-tool-2026-03-01"`

  - `"managed-agents-2026-04-01"`

  - `"dreaming-2026-04-21"`

  - `"thinking-token-count-2026-05-13"`

  - `"server-side-fallback-2026-06-01"`

  - `"server-side-fallback-2026-07-01"`

  - `"fallback-credit-2026-06-01"`

  - `"fallback-credit-2026-07-01"`

  - `"agent-memory-2026-07-22"`

  - `"mid-conversation-tool-changes-2026-07-01"`

  - `"compact-2026-01-12"`

  - `"computer-use-2025-11-24"`

  - `"mcp-tunnels-2026-06-22"`

  - `"structured-outputs-2025-11-13"`

  - `"task-budgets-2026-03-13"`

  - `"thinking-display-updates-2026-08-18"`

  - `"mid-conversation-output-config-2026-07-01"`

  - `"thinking-binding-controls-2026-08-01"`

  - `"mid-conversation-system-clear-at-2026-08-21"`

  - `"compact-2026-09-04"`

  - `"inline-tools-2026-09-15"`

  - `"mcp-client-2026-09-15"`

  - `"ce-plugins-2026-09-01"`

  - `"spend-limit-reads-2026-09-26"`

  - `"telemetry-destinations-2026-08-11"`

  - `"webhooks-2026-10-07"`

  - `"admin-user-sign-out-2026-10-08"`

  - `"message-threads-2026-08-12"`

  - `"analytics-usage-cost-2026-08-24"`

  - `"experimental-claude-tag-2026-10-21"`

  - `"admin-ip-allowlist-2026-10-22"`

  - `"ce-claude-code-managed-settings-2026-10-06"`

  - `"ce-connectors-2026-09-16"`

  - `"ce-project-tags-2026-10-09"`

  - `"efs-2026-10-01"`

  - `"google-managed-data-controls-2026-09-01"`

  - `"mcp-client-2026-11-21"`

  - `"platform-efs-attestation-2026-11-05"`

  - `"resumption-2026-10-08"`

  - `"thinking-display-titles-2026-12-01"`

  - `"user-profiles-billing-2026-10-01"`
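
Because `efs-2026-10-01` is required, a script that also sends other betas can add it unconditionally. This sketch assumes several values are sent as one comma-separated header; the helper `beta_header` is hypothetical.

```bash
# Hypothetical helper: prints an anthropic-beta header line that always
# starts with the required beta and skips duplicate values.
# Assumption: multiple betas are joined with commas in a single header.
beta_header() {
  local value beta
  value=efs-2026-10-01
  for beta in "$@"; do
    case ",$value," in
      *",$beta,"*) ;;               # already present, skip it
      *) value="$value,$beta" ;;    # append the new value
    esac
  done
  printf 'anthropic-beta: %s\n' "$value"
}

beta_header user-profiles-2026-09-04 efs-2026-10-01
# anthropic-beta: efs-2026-10-01,user-profiles-2026-09-04
```

The output can be passed to curl as `-H "$(beta_header)"`.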

## Returns

- `BetaExternalStorage object`

  A storage bucket in the organization's own cloud account. Anthropic writes
  inference data to the bucket from each Workspace that has it attached.

  - `type: "external_storage"`

    default: external_storage

  - `id: string`

    The External Storage ID, which starts with `estrg_`. On Claude Platform on AWS, storage whose `provider_config.type` is `aws` uses its bucket ARN as its ID instead: `arn:<partition>:s3:::<bucket_name>`, where `<partition>` is the partition of the bucket's region.

  - `created_at: string`

    format: date-time

  - `display_name: string or null`

    Human-friendly display name. Null if none was set.

  - `provider_config: BetaAWSExternalStorageConfig or BetaGCPExternalStorageConfig`

    - `BetaAWSExternalStorageConfig object`

      An Amazon S3 bucket.

      - `type: "aws"`

        default: aws

      - `account_id: string`

        12-digit ID of the AWS account that owns the bucket.

      - `bucket_name: string`

        The bucket's name, without `s3://`.

      - `region: string`

        The bucket's AWS region.

    - `BetaGCPExternalStorageConfig object`

      A Google Cloud Storage bucket.

      - `type: "gcp"`

        default: gcp

      - `bucket_name: string`

        The bucket's name, without `gs://`.

      - `project_number: string`

        Number of the Google Cloud project that holds the bucket.

      - `region: string`

        The bucket's Google Cloud region.

  - `setup_template_version: string or null`

    The version of Anthropic's setup template that defines the IAM role names this storage was found to use at activation. Null if no version was recorded, for example when the storage is not yet activated or is not on S3.

  - `status: BetaPendingConfigurationExternalStorageStatus or BetaAvailableExternalStorageStatus or BetaActiveExternalStorageStatus or BetaDrainingExternalStorageStatus`

    - `BetaPendingConfigurationExternalStorageStatus object`

      The storage isn't verified yet.

      - `type: "pending_configuration"`

        default: pending_configuration

    - `BetaAvailableExternalStorageStatus object`

      The storage is verified, no Workspace has it attached, and Anthropic doesn't use
      the bucket.

      - `type: "available"`

        default: available

      - `healthy: boolean`

        Whether the bucket passed its latest recorded check. It can stay `true` after the bucket stops working, so don't use it for monitoring.

      - `last_checked_at: string`

        When the bucket's latest recorded check ran, as an RFC 3339 timestamp.

        format: date-time

    - `BetaActiveExternalStorageStatus object`

      At least one Workspace has the storage attached.

      - `type: "active"`

        default: active

      - `healthy: boolean`

        Whether the bucket passed its latest recorded check. It can stay `true` after the bucket stops working, so don't use it for monitoring.

      - `last_checked_at: string`

        When the bucket's latest recorded check ran, as an RFC 3339 timestamp.

        format: date-time

    - `BetaDrainingExternalStorageStatus object`

      No Workspace has the storage attached. A Workspace can attach it again, unless
      `removal_started` is true.

      - `type: "draining"`

        default: draining

      - `healthy: boolean`

        Whether the bucket passed its latest recorded check. It can stay `true` after the bucket stops working, so don't use it for monitoring.

      - `last_checked_at: string`

        When the bucket's latest recorded check ran, as an RFC 3339 timestamp.

        format: date-time

      - `removal_started: boolean`

        True once a delete has started removing this storage. Removal can't be undone: the storage can no longer be attached, and another delete finishes the removal.

        default: false

  - `updated_at: string`

    format: date-time

  - `user_profile_id: string or null`

    The ID of the user profile the storage is bound to, or null if it isn't bound to one.
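
Both `provider_config` and `status` are unions keyed on `type`, so a client branches on that field first. The sketch below uses two hypothetical helpers, `bucket_uri` and `can_attach`. `can_attach` covers only draining storage, which a Workspace can attach again unless `removal_started` is true.

```bash
# Hypothetical helper: adds back the scheme that bucket_name omits.
# $1 = provider_config.type, $2 = provider_config.bucket_name.
bucket_uri() {
  case "$1" in
    aws) printf 's3://%s\n' "$2" ;;
    gcp) printf 'gs://%s\n' "$2" ;;
    *) return 1 ;;
  esac
}

# Hypothetical helper: succeeds if a Workspace could attach draining storage again.
# $1 = status.type, $2 = status.removal_started (defaults to false).
can_attach() {
  case "$1" in
    draining) [ "${2:-false}" != true ] ;;   # attachable until removal starts
    *) return 2 ;;                           # other statuses aren't covered by this helper
  esac
}

bucket_uri aws acme-safety-retention             # s3://acme-safety-retention
can_attach draining true || echo "not attachable"  # not attachable
```

The arguments could come from a response body through a JSON tool, for example `jq -r '.status.type'`.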

## Errors

Each code below is the value of `error.details.error_code` in the response body.

Like any method, this one can also return the general [HTTP errors](https://platform.claude.com/docs/en/api/errors?sdk=http).

- `grant_required` (HTTP status 400)

  Anthropic has not approved External Storage for the organization, for the Workspace, or (when the storage is bound to a user profile) for that user profile. Contact your Anthropic account team.

- `invalid_storage_arn` (HTTP status 400)

  On Claude Platform on AWS, the External Storage ID in the request is neither a bucket ARN nor an `estrg_` ID, or is the `estrg_` ID of AWS storage. Name AWS storage by its bucket ARN, `arn:<partition>:s3:::<bucket_name>`, which responses return as its `id`.

- `organization_not_eligible` (HTTP status 400)

  The feature isn't offered to this organization. The error's `message` either names the kind of organization or tells you to contact your Anthropic account team.

- `provider_not_allowed` (HTTP status 400)

  The request can't use External Storage on this cloud provider. The error's `message` says why.

- `storage_verification_failed` (HTTP status 400)

  The External Storage failed verification, so the request changed nothing. `failed_checks` lists what to fix.

- `user_profile_not_found` (HTTP status 400)

  The request depends on a user profile that does not exist in the organization or is no longer active. The request either names this user profile by ID, or names a resource, such as an External Key, that is bound to it.

- `sandbox_egress_restricted` (HTTP status 403)

  The request came from a Claude sandbox with restricted network access, and such a sandbox can't call this endpoint. Send the request from outside the sandbox, or from a sandbox with unrestricted network access.

- `authorization_check_unavailable` (HTTP status 503)

  One of the organization's approvals from Anthropic was temporarily unreadable, so the request changed nothing. Retry the request; if the response includes a `Retry-After` delay, wait that long first.
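
Of the codes listed, only `authorization_check_unavailable` calls for a plain retry; the others need a change to the request, the bucket or the organization's approvals. A minimal sketch of that decision follows. The helper `retry_delay` and its exponential fallback are assumptions, and it only understands a `Retry-After` value given in seconds.

```bash
# Hypothetical helper: prints seconds to wait, or fails if the error
# should not be retried as is.
# $1 = error.details.error_code, $2 = Retry-After value (may be empty),
# $3 = attempt number, starting at 1.
retry_delay() {
  [ "$1" = authorization_check_unavailable ] || return 1
  case "${2:-}" in
    '' | *[!0-9]*)
      # Assumption: with no numeric Retry-After, wait 2^attempt seconds.
      echo $((1 << ${3:-1}))
      ;;
    *) echo "$2" ;;  # honor the delay the server asked for
  esac
}

retry_delay authorization_check_unavailable 30 1  # 30
retry_delay authorization_check_unavailable '' 3  # 8
retry_delay grant_required '' 1 || echo "do not retry"  # do not retry
```

A real client would also cap the number of attempts and handle the general HTTP errors separately.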

## Example

```bash
curl "https://api.anthropic.com/v1/organizations/external_storage/$EXTERNAL_STORAGE_ID/activate" \
    -X POST \
    -H 'Content-Length: 0' \
    -H 'anthropic-version: 2026-10-21' \
    -H 'anthropic-beta: efs-2026-10-01' \
    -H "Authorization: Bearer $ANTHROPIC_API_KEY"
```

### Response (200)

```json
{
  "id": "estrg_01SDCCSbTxrXDpWc1phhtcfK",
  "created_at": "2024-10-30T23:58:27.427722Z",
  "display_name": "display_name",
  "provider_config": {
    "account_id": "111122223333",
    "bucket_name": "acme-safety-retention",
    "region": "us-east-1",
    "type": "aws"
  },
  "setup_template_version": "2",
  "status": {
    "type": "pending_configuration"
  },
  "type": "external_storage",
  "updated_at": "2024-10-30T23:58:27.427722Z",
  "user_profile_id": "uprof_01SDCCSbTxrXDpWc1phhtcfK"
}
```
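
By default curl exits with status 0 even when the server returns a 400, so a script has to read the HTTP status itself. This sketch wraps the same request in a hypothetical function, `activate_storage`, and assumes that only a 200 response counts as success.

```bash
# Hypothetical wrapper: prints the response body and succeeds only on HTTP 200.
# $1 = External Storage ID. Reads ANTHROPIC_API_KEY from the environment.
activate_storage() {
  local response http_status
  # -w appends the status code on its own line after the body.
  response=$(curl -sS -w '\n%{http_code}' \
    "https://api.anthropic.com/v1/organizations/external_storage/$1/activate" \
    -X POST \
    -H 'Content-Length: 0' \
    -H 'anthropic-version: 2026-10-21' \
    -H 'anthropic-beta: efs-2026-10-01' \
    -H "Authorization: Bearer $ANTHROPIC_API_KEY") || return 1

  http_status=$(printf '%s\n' "$response" | tail -n 1)  # last line: status code
  printf '%s\n' "$response" | sed '$d'                  # everything else: body
  [ "$http_status" = 200 ]                              # Assumption: 200 means success
}
```

Calling `activate_storage "$EXTERNAL_STORAGE_ID"` prints the body in both cases, so the error code stays available when the function fails.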

## Example (Claude Platform on AWS)

```bash
curl "https://aws-external-anthropic.$AWS_REGION.api.aws/v1/organizations/external_storage/$EXTERNAL_STORAGE_ID/activate" \
    -X POST \
    -H 'anthropic-version: 2026-10-21' \
    -H 'anthropic-beta: efs-2026-10-01' \
    --aws-sigv4 "aws:amz:$AWS_REGION:aws-external-anthropic" \
    --user "$AWS_ACCESS_KEY_ID:$AWS_SECRET_ACCESS_KEY" \
    -H "x-amz-security-token: $AWS_SESSION_TOKEN" \
    -H "anthropic-workspace-id: $ANTHROPIC_AWS_WORKSPACE_ID"
```
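
On this platform, naming AWS storage by an `estrg_` ID returns `invalid_storage_arn`, so a script can check the shape of the ID before sending the request. The helper `id_matches_provider` is hypothetical and only tests prefixes; it assumes Google Cloud storage keeps its `estrg_` ID.

```bash
# Hypothetical helper: succeeds if the ID has the expected shape on
# Claude Platform on AWS.
# $1 = provider_config.type, $2 = External Storage ID.
id_matches_provider() {
  case "$1 $2" in
    "aws arn:"?*":s3:::"?*) return 0 ;;  # AWS storage: bucket ARN
    "gcp estrg_"?*) return 0 ;;          # Assumption: GCP storage keeps its estrg_ ID
    *) return 1 ;;
  esac
}

id_matches_provider aws estrg_01SDCCSbTxrXDpWc1phhtcfK || echo "use the bucket ARN"
# use the bucket ARN
```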