---
title: Add a Telemetry Destination Workspace
url: https://platform.claude.com/docs/en/api/beta/organization/telemetry_destinations/workspaces/add
---

# Add a Telemetry Destination Workspace

**POST** `/v1/organizations/telemetry_destinations/{destination_id}/workspaces/{workspace_id}`

Add one workspace to a destination's workspace list.

When the destination's `workspaces.type` is `include`, the workspace's spans start going to the destination. When it is `exclude`, they stop. A list holds at most 1,000 workspaces.
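
The same list entry has opposite effects in the two modes. The following is a minimal local sketch of that rule and makes no API call. The `covers` helper and the IDs `wrkspc_a` and `wrkspc_b` are hypothetical, and the sketch assumes that list membership alone decides coverage.

```bash
# Hypothetical helper: covers MODE WORKSPACE_ID [LISTED_ID...]
# Exits 0 if a destination in MODE would receive the workspace's spans.
# Assumption: list membership alone decides coverage.
covers() {
  mode=$1
  workspace=$2
  shift 2

  # Check whether the workspace is among the remaining (listed) IDs.
  listed=no
  for id in "$@"; do
    if [ "$id" = "$workspace" ]; then listed=yes; fi
  done

  case $mode in
    include) [ "$listed" = yes ] ;;  # only listed workspaces are covered
    exclude) [ "$listed" = no ] ;;   # listed workspaces are left out
    *) echo "unsupported mode: $mode" >&2; return 2 ;;
  esac
}

# Placeholder IDs: wrkspc_a is on the list in both calls.
covers include wrkspc_a wrkspc_a wrkspc_b && echo "include: spans exported"
covers exclude wrkspc_a wrkspc_a wrkspc_b || echo "exclude: spans not exported"
```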

Adding a workspace that is already on the list changes nothing and returns the existing entry. You can't add an archived workspace that isn't already on the list. A destination whose `workspaces.type` is `all` has no list, so the API returns 400. To change which workspaces such a destination covers, update its `workspaces` field.
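
These rules can be read as a short sequence of checks. The sketch below predicts the outcome of an add request locally. The `predict_add` helper, its output strings, and the IDs are hypothetical. The order of the checks and the rejection of a 1,001st workspace are assumptions, not a description of the server's logic.

```bash
# Hypothetical helper: predict_add MODE ARCHIVED WORKSPACE_ID [LISTED_ID...]
# ARCHIVED is "yes" or "no". Prints the expected outcome of the request.
# Assumption: the checks run in this order.
predict_add() {
  mode=$1
  archived=$2
  workspace=$3
  shift 3

  # A destination of type "all" has no list to add to.
  if [ "$mode" = all ]; then echo "400: no list"; return; fi

  # An ID that is already listed returns the existing entry.
  for id in "$@"; do
    if [ "$id" = "$workspace" ]; then echo "existing entry"; return; fi
  done

  # An archived workspace that isn't listed yet can't be added.
  if [ "$archived" = yes ]; then echo "rejected: archived"; return; fi

  # Assumption: a full list (1,000 entries) rejects new workspaces.
  if [ "$#" -ge 1000 ]; then echo "rejected: list full"; return; fi

  echo "added"
}

predict_add include no wrkspc_a wrkspc_a   # prints "existing entry"
predict_add include yes wrkspc_b wrkspc_a  # prints "rejected: archived"
```

The membership check comes before the archive check because the archive restriction applies only to workspaces that aren't on the list yet.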

See the [OpenTelemetry export guide](https://platform.claude.com/docs/en/manage-claude/opentelemetry/api?sdk=http#choose-workspaces-for-a-destination) to learn more about choosing workspaces for a destination.

## Path parameters

- `destination_id: string`

  ID of the destination (`tdst_...`).

- `workspace_id: string`

  ID of the workspace to add (`wrkspc_...`).
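
Because both parameters are positional path segments, a prefix check can catch swapped IDs before a request is sent. This is a minimal sketch: the `workspace_path` helper and the example IDs are hypothetical, and it checks only the `tdst_` and `wrkspc_` prefixes, not whether the IDs exist.

```bash
# Hypothetical helper: workspace_path DESTINATION_ID WORKSPACE_ID
# Prints the request path, or fails if an ID lacks the expected prefix.
workspace_path() {
  case $1 in
    tdst_?*) ;;  # prefix followed by at least one character
    *) echo "not a destination ID: $1" >&2; return 1 ;;
  esac
  case $2 in
    wrkspc_?*) ;;  # prefix followed by at least one character
    *) echo "not a workspace ID: $2" >&2; return 1 ;;
  esac
  printf '/v1/organizations/telemetry_destinations/%s/workspaces/%s\n' "$1" "$2"
}

# Placeholder IDs for illustration only.
workspace_path tdst_example wrkspc_example
```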

## Headers

- `"anthropic-version": optional string`

  The version of the Claude API you want to use.

  Read more about [versioning and our version history](https://platform.claude.com/docs/en/api/versioning?sdk=http).

- `"anthropic-beta": optional array of AnthropicBeta`

  Optional header to specify the beta version(s) you want to use.

  - `string`

  - `"computer-use-2024-10-22"`

  - `"computer-use-2025-01-24"`

  - `"output-128k-2025-02-19"`

  - `"mcp-client-2025-04-04"`

  - `"mcp-client-2025-11-20"`

  - `"dev-full-thinking-2025-05-14"`

  - `"interleaved-thinking-2025-05-14"`

  - `"code-execution-2025-05-22"`

  - `"context-1m-2025-08-07"`

  - `"context-management-2025-06-27"`

  - `"model-context-window-exceeded-2025-08-26"`

  - `"fast-mode-2026-02-01"`

  - `"output-300k-2026-03-24"`

  - `"user-profiles-2026-03-24"`

  - `"user-profiles-2026-08-18"`

  - `"user-profiles-2026-09-04"`

  - `"advisor-tool-2026-03-01"`

  - `"managed-agents-2026-04-01"`

  - `"dreaming-2026-04-21"`

  - `"thinking-token-count-2026-05-13"`

  - `"server-side-fallback-2026-06-01"`

  - `"server-side-fallback-2026-07-01"`

  - `"fallback-credit-2026-06-01"`

  - `"fallback-credit-2026-07-01"`

  - `"agent-memory-2026-07-22"`

  - `"mid-conversation-tool-changes-2026-07-01"`

  - `"compact-2026-01-12"`

  - `"computer-use-2025-11-24"`

  - `"mcp-tunnels-2026-06-22"`

  - `"structured-outputs-2025-11-13"`

  - `"task-budgets-2026-03-13"`

  - `"thinking-display-updates-2026-08-18"`

  - `"mid-conversation-output-config-2026-07-01"`

  - `"thinking-binding-controls-2026-08-01"`

  - `"mid-conversation-system-clear-at-2026-08-21"`

  - `"compact-2026-09-04"`

  - `"inline-tools-2026-09-15"`

  - `"mcp-client-2026-09-15"`

  - `"ce-plugins-2026-09-01"`

  - `"spend-limit-reads-2026-09-26"`

  - `"telemetry-destinations-2026-08-11"`

  - `"webhooks-2026-10-07"`

  - `"admin-user-sign-out-2026-10-08"`

  - `"message-threads-2026-08-12"`

  - `"analytics-usage-cost-2026-08-24"`

  - `"experimental-claude-tag-2026-10-21"`

  - `"admin-ip-allowlist-2026-10-22"`

  - `"ce-claude-code-managed-settings-2026-10-06"`

  - `"ce-connectors-2026-09-16"`

  - `"ce-project-tags-2026-10-09"`

  - `"efs-2026-10-01"`

  - `"google-managed-data-controls-2026-09-01"`

  - `"mcp-client-2026-11-21"`

  - `"platform-efs-attestation-2026-11-05"`

  - `"resumption-2026-10-08"`

  - `"thinking-display-titles-2026-12-01"`

  - `"user-profiles-billing-2026-10-01"`
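
The header takes an array of values. The sketch below builds it for curl, assuming that several betas are sent as one comma-separated header value. The `beta_header` helper is hypothetical, and `telemetry-destinations-2026-08-11` is picked from the list by name only, so check whether your request needs it.

```bash
# Hypothetical helper: beta_header BETA [BETA...]
# Assumption: multiple betas go in one comma-separated header value.
beta_header() {
  # Run in a subshell so the IFS change doesn't leak to the caller.
  # "$*" joins the arguments with the first character of IFS.
  (IFS=,; printf 'anthropic-beta: %s\n' "$*")
}

beta_header telemetry-destinations-2026-08-11
# prints "anthropic-beta: telemetry-destinations-2026-08-11"
```

Pass the result to curl with `-H "$(beta_header telemetry-destinations-2026-08-11)"`.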

## Returns

- `BetaTelemetryDestinationWorkspace object`

  A workspace on a telemetry destination's workspace list.

  Under `include`, the destination covers this workspace. Under `exclude`, the destination covers every workspace except those on its list, including this one. The entry doesn't have an `id`. Its `telemetry_destination_id` and `workspace_id` together identify it.

  - `type: "telemetry_destination_workspace"`

  - `created_at: string`

    Time the workspace was added to the list.

    format: date-time

  - `telemetry_destination_id: string`

    ID of the telemetry destination (`tdst_...`).

  - `workspace_id: string`

    ID of the workspace (`wrkspc_...`).
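
Since an entry has no `id`, a client that tracks entries needs its own key. One option is to join the two IDs, as in this sketch. The helpers `json_field` and `entry_key`, the `/` separator, and the sample IDs are hypothetical. The `sed` extraction assumes a flat object with unescaped string values, so a JSON parser such as `jq` is the safer choice for anything more complex.

```bash
# Hypothetical helper: json_field NAME JSON
# Assumption: JSON is a flat object and the value has no escaped quotes.
json_field() {
  printf '%s\n' "$2" | sed -n "s/.*\"$1\": *\"\([^\"]*\)\".*/\1/p"
}

# Hypothetical helper: entry_key JSON
# Joins the two IDs that together identify an entry.
entry_key() {
  printf '%s/%s\n' \
    "$(json_field telemetry_destination_id "$1")" \
    "$(json_field workspace_id "$1")"
}

# Trimmed sample entry with placeholder IDs.
entry='{"telemetry_destination_id": "tdst_example", "workspace_id": "wrkspc_example"}'
entry_key "$entry"  # prints "tdst_example/wrkspc_example"
```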

## Example

```bash
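# Set DESTINATION_ID, WORKSPACE_ID, and ANTHROPIC_API_KEY first.
# The request has no body, so Content-Length is 0.
curl "https://api.anthropic.com/v1/organizations/telemetry_destinations/$DESTINATION_ID/workspaces/$WORKSPACE_ID" \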
    -X POST \
    -H 'Content-Length: 0' \
    -H 'anthropic-version: 2026-10-21' \
    -H "Authorization: Bearer $ANTHROPIC_API_KEY"
```

### Response (200)

```json
{
  "created_at": "2019-12-27T18:11:19.117Z",
  "telemetry_destination_id": "telemetry_destination_id",
  "type": "telemetry_destination_workspace",
  "workspace_id": "workspace_id"
}
```
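
The endpoint adds one workspace per request, and repeating a request changes nothing, so a loop can add several workspaces and be rerun after a partial failure. This sketch reuses the URL and headers from the curl request. The `add_workspace` and `add_workspaces` helpers are hypothetical, and treating every status other than 200 as a failure is an assumption.

```bash
# Hypothetical helper: add_workspace DESTINATION_ID WORKSPACE_ID
add_workspace() {
  # Discard the body and capture only the HTTP status code.
  code=$(curl -sS -o /dev/null -w '%{http_code}' \
    "https://api.anthropic.com/v1/organizations/telemetry_destinations/$1/workspaces/$2" \
    -X POST \
    -H 'Content-Length: 0' \
    -H 'anthropic-version: 2026-10-21' \
    -H "Authorization: Bearer $ANTHROPIC_API_KEY") || code=000

  # Assumption: any status other than 200 counts as a failure.
  if [ "$code" = 200 ]; then
    echo "$2: on the list"
  else
    echo "$2: failed with HTTP $code" >&2
    return 1
  fi
}

# Hypothetical helper: add_workspaces DESTINATION_ID WORKSPACE_ID...
# Tries every workspace and fails if any request failed.
add_workspaces() {
  destination=$1
  shift
  failed=0
  for workspace in "$@"; do
    add_workspace "$destination" "$workspace" || failed=$((failed + 1))
  done
  [ "$failed" -eq 0 ]
}
```

Call it as `add_workspaces "$DESTINATION_ID" "$WORKSPACE_ID_1" "$WORKSPACE_ID_2"`, where the two workspace variables are placeholders. If every request returns 400, check whether the destination's `workspaces.type` is `all`.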

## Example (Claude Platform on AWS)

```bash
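# --aws-sigv4 signs the request and needs curl 7.75.0 or later.
# x-amz-security-token carries the session token for temporary credentials.
curl "https://aws-external-anthropic.$AWS_REGION.api.aws/v1/organizations/telemetry_destinations/$DESTINATION_ID/workspaces/$WORKSPACE_ID" \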
    -X POST \
    -H 'anthropic-version: 2026-10-21' \
    --aws-sigv4 "aws:amz:$AWS_REGION:aws-external-anthropic" \
    --user "$AWS_ACCESS_KEY_ID:$AWS_SECRET_ACCESS_KEY" \
    -H "x-amz-security-token: $AWS_SESSION_TOKEN" \
    -H "anthropic-workspace-id: $ANTHROPIC_AWS_WORKSPACE_ID"
```

## Example (Google Cloud, Anthropic managed)

```bash
# The bearer token comes from your Application Default Credentials.
curl "https://claude.googleapis.com/v1/projects/$ANTHROPIC_GOOGLE_CLOUD_PROJECT/locations/global/claudeOrganization/invoke/v1/organizations/telemetry_destinations/$DESTINATION_ID/workspaces/$WORKSPACE_ID" \
    -X POST \
    -H 'Content-Length: 0' \
    -H 'anthropic-version: 2026-10-21' \
    -H "Authorization: Bearer $(gcloud auth application-default print-access-token)"
```