---
title: Add Federation Rule Workspace
url: https://platform.claude.com/docs/en/api/beta/organization/federation/rules/workspaces/add
---

# Add Federation Rule Workspace

**POST** `/v1/organizations/federation_rules/{federation_rule_id}/workspaces`

**Requires an OAuth access token with the `org:admin` scope**, from `ant auth login --scope org:admin` or a workload identity federation rule; Admin API keys are not accepted. See [Manage WIF with the Admin API](https://platform.claude.com/docs/en/manage-claude/wif-admin-api?sdk=http).

Enable a federation rule for a workspace.

This call is idempotent: re-enabling returns the existing enablement. The
rule and the workspace must both belong to your organization, and archived
rules are rejected with HTTP 400. Enabling does not check whether the rule's
target service account is a member of the workspace. That check happens at
token exchange, which is rejected unless the target is a member (it is
implicitly a member of the default workspace). With an OAuth token, you can
manage rules whose `oauth_scope` is `workspace:developer` or
`workspace:inference`. For other scopes, you may need a Console session. See
[Permissions and
constraints](https://platform.claude.com/docs/en/manage-claude/wif-admin-api?sdk=http#permissions-and-constraints).
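
A minimal sketch of how a script might act on these rules: it treats a 200 as success whether the enablement is new or already existed, and reports a 400 separately. The function name `enable_rule_workspace` and the variable `ANTHROPIC_OAUTH_TOKEN` are hypothetical names chosen for illustration.

```bash
# Hypothetical helper: enable a rule for a workspace and print the response body.
# Assumption: ANTHROPIC_OAUTH_TOKEN (hypothetical name) holds an org:admin OAuth access token.
enable_rule_workspace() {
  local rule_id="$1" workspace_id="$2" response http_status body

  # -w appends the HTTP status code on its own line after the body.
  response=$(curl -sS -w '\n%{http_code}' \
    "https://api.anthropic.com/v1/organizations/federation_rules/${rule_id}/workspaces" \
    -H 'Content-Type: application/json' \
    -H 'anthropic-version: 2026-10-21' \
    -H "Authorization: Bearer ${ANTHROPIC_OAUTH_TOKEN}" \
    -d "{\"workspace_id\": \"${workspace_id}\"}") || return 1

  # The last line is the status code; everything before it is the body.
  http_status=$(printf '%s\n' "$response" | tail -n 1)
  body=$(printf '%s\n' "$response" | sed '$d')

  case "$http_status" in
    200)
      # Either newly enabled or already enabled.
      printf '%s\n' "$body"
      ;;
    400)
      # An archived rule is one documented cause of a 400.
      printf 'Rejected with 400 (is the rule archived?): %s\n' "$body" >&2
      return 1
      ;;
    *)
      printf 'Request failed with status %s: %s\n' "$http_status" "$body" >&2
      return 1
      ;;
  esac
}
```

Because the call is idempotent, `enable_rule_workspace "$FEDERATION_RULE_ID" wrkspc_01AbCdEfGhJkLmNpQrStUvWx` can be rerun safely. A 200 does not confirm that token exchange will succeed, since membership is checked only at exchange time.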

## Path parameters

- `federation_rule_id: string`

  ID of the federation rule.

## Headers

- `"anthropic-version": optional string`

  The version of the Claude API you want to use.

  Read more about [versioning and our version history](https://platform.claude.com/docs/en/api/versioning?sdk=http).

- `"anthropic-beta": optional array of AnthropicBeta`

  Optional header to specify the beta version(s) you want to use.

  - `string`

  - `"computer-use-2024-10-22"`

  - `"computer-use-2025-01-24"`

  - `"output-128k-2025-02-19"`

  - `"mcp-client-2025-04-04"`

  - `"mcp-client-2025-11-20"`

  - `"dev-full-thinking-2025-05-14"`

  - `"interleaved-thinking-2025-05-14"`

  - `"code-execution-2025-05-22"`

  - `"context-1m-2025-08-07"`

  - `"context-management-2025-06-27"`

  - `"model-context-window-exceeded-2025-08-26"`

  - `"fast-mode-2026-02-01"`

  - `"output-300k-2026-03-24"`

  - `"user-profiles-2026-03-24"`

  - `"user-profiles-2026-08-18"`

  - `"user-profiles-2026-09-04"`

  - `"advisor-tool-2026-03-01"`

  - `"managed-agents-2026-04-01"`

  - `"dreaming-2026-04-21"`

  - `"thinking-token-count-2026-05-13"`

  - `"server-side-fallback-2026-06-01"`

  - `"server-side-fallback-2026-07-01"`

  - `"fallback-credit-2026-06-01"`

  - `"fallback-credit-2026-07-01"`

  - `"agent-memory-2026-07-22"`

  - `"mid-conversation-tool-changes-2026-07-01"`

  - `"compact-2026-01-12"`

  - `"computer-use-2025-11-24"`

  - `"mcp-tunnels-2026-06-22"`

  - `"structured-outputs-2025-11-13"`

  - `"task-budgets-2026-03-13"`

  - `"thinking-display-updates-2026-08-18"`

  - `"mid-conversation-output-config-2026-07-01"`

  - `"thinking-binding-controls-2026-08-01"`

  - `"mid-conversation-system-clear-at-2026-08-21"`

  - `"compact-2026-09-04"`

  - `"inline-tools-2026-09-15"`

  - `"mcp-client-2026-09-15"`

  - `"ce-plugins-2026-09-01"`

  - `"spend-limit-reads-2026-09-26"`

  - `"telemetry-destinations-2026-08-11"`

  - `"webhooks-2026-10-07"`

  - `"admin-user-sign-out-2026-10-08"`

  - `"message-threads-2026-08-12"`

  - `"analytics-usage-cost-2026-08-24"`

  - `"experimental-claude-tag-2026-10-21"`

  - `"admin-ip-allowlist-2026-10-22"`

  - `"ce-claude-code-managed-settings-2026-10-06"`

  - `"ce-connectors-2026-09-16"`

  - `"ce-project-tags-2026-10-09"`

  - `"efs-2026-10-01"`

  - `"google-managed-data-controls-2026-09-01"`

  - `"mcp-client-2026-11-21"`

  - `"platform-efs-attestation-2026-11-05"`

  - `"resumption-2026-10-08"`

  - `"thinking-display-titles-2026-12-01"`

  - `"user-profiles-billing-2026-10-01"`
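
The `anthropic-beta` array still has to be sent as an HTTP header. A minimal sketch, assuming multiple values are joined with commas in a single header; `beta_header` is a hypothetical helper, and this page does not list any beta value as required for this endpoint.

```bash
# Hypothetical helper: build an anthropic-beta header line from its arguments.
# Assumption: multiple beta values are comma-separated in one header.
beta_header() {
  # "$*" joins the arguments using the first character of IFS.
  local IFS=,
  printf 'anthropic-beta: %s\n' "$*"
}
```

Pass the result to curl as `-H "$(beta_header <value> <value>)"`, substituting values from the list.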

## Body parameters

- `workspace_id: string`

  Tagged ID of the workspace to enable this rule for.

## Returns

- `BetaFederationRuleWorkspace object`

  - `type: "federation_rule_workspace"`

    default: federation_rule_workspace

  - `created_at: string`

    When this workspace was enabled for the rule.

    format: date-time

  - `created_by_actor_id: string or null`

    Tagged ID (`user_...` or `svac_...`) of the actor that enabled this workspace for the rule, if known.

  - `federation_rule_id: string`

    Tagged ID of the federation rule.

  - `workspace_id: string`

    Tagged ID of the workspace this rule is enabled for.

  - `workspace_name: string or null`

    Workspace display name. Populated when listing; null in the enable response.
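
Two fields are nullable, so a consumer needs fallbacks. A minimal sketch, assuming `jq` is installed; `summarize_enablement` and the `unknown actor` label are hypothetical choices for illustration.

```bash
# Hypothetical helper: read a BetaFederationRuleWorkspace object on stdin
# and print a one-line summary. Assumption: jq is on PATH.
summarize_enablement() {
  # The // operator substitutes the right-hand value when the left is null:
  # workspace_id stands in for a null workspace_name, and a fixed label
  # stands in for a null created_by_actor_id.
  jq -r '"\(.workspace_name // .workspace_id) enabled at \(.created_at) by \(.created_by_actor_id // "unknown actor")"'
}
```

For the enable response, where `workspace_name` is null, the summary shows the workspace ID.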

## Errors

Any method can also return the general [HTTP errors](https://platform.claude.com/docs/en/api/errors?sdk=http).

Each code below is the value of `error.details.error_code` in the response body.

- `sandbox_egress_restricted` (HTTP status 403)

  The request came from a Claude sandbox with restricted network access, which is not allowed to make this request. Send it from outside the sandbox, or from a sandbox with unrestricted network access.
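
A 403 alone does not identify this error, so a script can check the error code as well. A minimal sketch; `is_sandbox_restricted` is a hypothetical helper that uses a text match rather than a JSON parser to look for the code, which is the value of `error.details.error_code` in the response body.

```bash
# Hypothetical helper: succeed only for a 403 whose body carries
# the sandbox_egress_restricted error code.
# The code is the value of error.details.error_code in the body.
is_sandbox_restricted() {
  local http_status="$1" body="$2"

  [ "$http_status" = 403 ] || return 1

  # Allow optional whitespace around the colon in the JSON text.
  printf '%s\n' "$body" |
    grep -Eq '"error_code"[[:space:]]*:[[:space:]]*"sandbox_egress_restricted"'
}
```

When it succeeds, retrying from the same sandbox will not help; send the request from a different environment instead.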

## Example

```bash
curl https://api.anthropic.com/v1/organizations/federation_rules/$FEDERATION_RULE_ID/workspaces \
    -H 'Content-Type: application/json' \
    -H 'anthropic-version: 2026-10-21' \
    -H "Authorization: Bearer $ANTHROPIC_API_KEY" \
    -d '{
          "workspace_id": "wrkspc_01AbCdEfGhJkLmNpQrStUvWx"
        }'
```

### Response (200)

```json
{
  "created_at": "2024-10-30T23:58:27.427722Z",
  "created_by_actor_id": "created_by_actor_id",
  "federation_rule_id": "federation_rule_id",
  "type": "federation_rule_workspace",
  "workspace_id": "workspace_id",
  "workspace_name": "workspace_name"
}
```