---
title: Add Project Tag Value
url: https://platform.claude.com/docs/en/api/beta/organization/apps/project_tag_keys/values/create
---

# Add Project Tag Value

**POST** `/v1/organizations/apps/project_tag_keys/{project_tag_key_id}/values`

Add a value to a tag key's list. If the value is already on the list, it's returned unchanged. An archived value stays archived, so check `archived_at` in the response.

If the key's `allow_any_value` is `true`, the request returns a `400` with error code `tag_key_not_list`. If the key is archived, it returns a `400` with error code `tag_key_archived`.
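
Because a successful response can describe an archived value, callers need to tell the two cases apart. The following is a minimal sketch of that check. The helper name `tag_value_state` is hypothetical, the sample bodies are trimmed to the relevant fields, and `grep` stands in for a real JSON parser to avoid extra dependencies.

```bash
# Hypothetical helper: prints "active" or "archived" for the response body in $1.
# Assumption: pattern matching is a stand-in for a proper JSON parser.
tag_value_state() {
  # Join the body into one line so pretty-printed JSON also matches.
  body=$(printf '%s' "$1" | tr -d '\n')
  if printf '%s' "$body" | grep -Eq '"archived_at"[[:space:]]*:[[:space:]]*null'; then
    echo active
  elif printf '%s' "$body" | grep -Eq '"archived_at"[[:space:]]*:[[:space:]]*"'; then
    echo archived
  else
    # No archived_at field, for example an error body.
    echo "archived_at not found in response" >&2
    return 1
  fi
}

tag_value_state '{"type": "project_tag_value", "archived_at": null}'         # prints "active"
tag_value_state '{"archived_at": "2019-12-27T18:11:19.117Z", "value": "x"}'  # prints "archived"
```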

**Accepted credentials:** an organization-level Admin API key with the `write:project_tags` scope.

Every request must include the beta header `anthropic-beta: ce-project-tags-2026-10-09`. The SDKs and the `ant` CLI send it for you. A request without it, or from an organization that doesn't have access to project tags, returns `404`. The Admin API for project tags is in beta for eligible Claude Enterprise organizations. See [Before you begin](https://platform.claude.com/docs/en/manage-claude/project-tags?sdk=http#before-you-begin).

A write that returns `503` may still have been applied. Retrying it is safe, because a value that's already on the list is returned unchanged.
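
One way to act on this is to retry only on `503`, with exponential backoff. This is a sketch, not a prescribed policy: the function name `add_value_with_retry`, the limit of four attempts, and the one-second starting delay are assumptions. The URL and headers match the request under Example.

```bash
# Hypothetical helper: POSTs the JSON in $2 to the tag key in $1, writes the
# response body to the file in $3, and prints the final HTTP status code.
add_value_with_retry() {
  key_id=$1
  json_body=$2
  out_file=$3
  attempt=1
  max_attempts=4  # assumption: pick a limit that suits your workload
  delay=1         # assumption: seconds to wait before the first retry
  while :; do
    # -o saves the body; -w prints only the status code to stdout.
    http_status=$(curl -sS -o "$out_file" -w '%{http_code}' \
      "https://api.anthropic.com/v1/organizations/apps/project_tag_keys/$key_id/values" \
      -H 'Content-Type: application/json' \
      -H 'anthropic-version: 2026-10-21' \
      -H 'anthropic-beta: ce-project-tags-2026-10-09' \
      -H "Authorization: Bearer $ANTHROPIC_API_KEY" \
      -d "$json_body") || return 1  # curl itself failed (for example, no connection)
    # Stop on any status other than 503, or once the attempts run out.
    if [ "$http_status" != 503 ] || [ "$attempt" -ge "$max_attempts" ]; then
      break
    fi
    sleep "$delay"
    delay=$((delay * 2))  # double the wait after each 503
    attempt=$((attempt + 1))
  done
  echo "$http_status"
}
```

For example, `add_value_with_retry "$PROJECT_TAG_KEY_ID" '{"value": "x"}' response.json` prints the last status code it received and leaves the body in `response.json`.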

## Path parameters

- `project_tag_key_id: string`

  ID of the tag key (prefixed `tkey_`).

## Headers

- `"anthropic-version": optional string`

  The version of the Claude API you want to use.

  Read more about [versioning and our version history](https://platform.claude.com/docs/en/api/versioning?sdk=http).

- `"anthropic-beta": array of AnthropicBeta`

  This endpoint is in beta: requests must send `ce-project-tags-2026-10-09` in this header.

  - `string`

  - `"computer-use-2024-10-22"`

  - `"computer-use-2025-01-24"`

  - `"output-128k-2025-02-19"`

  - `"mcp-client-2025-04-04"`

  - `"mcp-client-2025-11-20"`

  - `"dev-full-thinking-2025-05-14"`

  - `"interleaved-thinking-2025-05-14"`

  - `"code-execution-2025-05-22"`

  - `"context-1m-2025-08-07"`

  - `"context-management-2025-06-27"`

  - `"model-context-window-exceeded-2025-08-26"`

  - `"fast-mode-2026-02-01"`

  - `"output-300k-2026-03-24"`

  - `"user-profiles-2026-03-24"`

  - `"user-profiles-2026-08-18"`

  - `"user-profiles-2026-09-04"`

  - `"advisor-tool-2026-03-01"`

  - `"managed-agents-2026-04-01"`

  - `"dreaming-2026-04-21"`

  - `"thinking-token-count-2026-05-13"`

  - `"server-side-fallback-2026-06-01"`

  - `"server-side-fallback-2026-07-01"`

  - `"fallback-credit-2026-06-01"`

  - `"fallback-credit-2026-07-01"`

  - `"agent-memory-2026-07-22"`

  - `"mid-conversation-tool-changes-2026-07-01"`

  - `"compact-2026-01-12"`

  - `"computer-use-2025-11-24"`

  - `"mcp-tunnels-2026-06-22"`

  - `"structured-outputs-2025-11-13"`

  - `"task-budgets-2026-03-13"`

  - `"thinking-display-updates-2026-08-18"`

  - `"mid-conversation-output-config-2026-07-01"`

  - `"thinking-binding-controls-2026-08-01"`

  - `"mid-conversation-system-clear-at-2026-08-21"`

  - `"compact-2026-09-04"`

  - `"inline-tools-2026-09-15"`

  - `"mcp-client-2026-09-15"`

  - `"ce-plugins-2026-09-01"`

  - `"spend-limit-reads-2026-09-26"`

  - `"telemetry-destinations-2026-08-11"`

  - `"webhooks-2026-10-07"`

  - `"admin-user-sign-out-2026-10-08"`

  - `"message-threads-2026-08-12"`

  - `"analytics-usage-cost-2026-08-24"`

  - `"experimental-claude-tag-2026-10-21"`

  - `"admin-ip-allowlist-2026-10-22"`

  - `"ce-claude-code-managed-settings-2026-10-06"`

  - `"ce-connectors-2026-09-16"`

  - `"ce-project-tags-2026-10-09"`

  - `"efs-2026-10-01"`

  - `"google-managed-data-controls-2026-09-01"`

  - `"mcp-client-2026-11-21"`

  - `"platform-efs-attestation-2026-11-05"`

  - `"resumption-2026-10-08"`

  - `"thinking-display-titles-2026-12-01"`

  - `"user-profiles-billing-2026-10-01"`

## Body parameters

- `value: string`

  The value to add, 1 to 256 characters. Values are compared exactly and case-sensitively. If the value is already on the list, it's returned unchanged. An archived value stays archived, so check `archived_at` in the response.

  minLength: 1, maxLength: 256
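
A client can catch some invalid values before sending them. The sketch below applies the length limit plus some of the rules listed for `invalid_tag_value` under Errors. The name `is_plausible_tag_value` is hypothetical. It doesn't detect invisible or blank-looking characters, so the API's response remains the final word.

```bash
# Hypothetical pre-check: succeeds if $1 passes a subset of the documented rules.
is_plausible_tag_value() {
  v=$1
  if [ "${#v}" -lt 1 ] || [ "${#v}" -gt 256 ]; then
    return 1
  fi
  case $v in
    [[:space:]]* | *[[:space:]]) return 1 ;;             # leading or trailing whitespace
    [Aa][Nn][Tt][Hh][Rr][Oo][Pp][Ii][Cc]:*) return 1 ;;  # "anthropic:" prefix, any case
    *[[:cntrl:]]*) return 1 ;;                           # control characters, such as newlines
  esac
  return 0
}

is_plausible_tag_value 'x' && echo "ok"                  # prints "ok"
is_plausible_tag_value 'Anthropic:x' || echo "rejected"  # prints "rejected"
```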

## Returns

- `BetaProjectTagValue object`

  One of a tag key's listed values.

  - `type: "project_tag_value"`

    Object type. Always `project_tag_value`.

    default: project_tag_value

  - `archived_at: string or null`

    RFC 3339 datetime at which the value was archived, or `null` while it is active.

    format: date-time

  - `created_at: string`

    RFC 3339 datetime at which the tag key first had this value, whether it was added to the list or set on a project.

    format: date-time

  - `project_tag_key_id: string`

    ID of the tag key the value belongs to (prefixed `tkey_`).

  - `value: string`

    The value's text. Unique within its tag key and matched exactly, including letter case.

## Errors

In addition to the codes listed here, any method can return the general [HTTP errors](https://platform.claude.com/docs/en/api/errors?sdk=http).

Each code below is the value of `error.details.error_code` in the response body.

- `cmek_key_disabled` (HTTP status 400)

  The workspace's customer-managed encryption key is disabled or revoked. Re-enable the key, then retry.

- `invalid_tag_value` (HTTP status 400)

  A tag value is invalid. It must be a string of 1 to 256 characters with no leading or trailing whitespace, no `anthropic:` prefix (in any letter case), and no control, line-break, invisible, or blank-looking characters. A project's tags also accept `null`, which removes a key's value.

- `tag_key_archived` (HTTP status 400)

  The tag key is archived. Values cannot be added to it, and a project's value for it can only be removed or sent back unchanged.

- `tag_key_not_list` (HTTP status 400)

  The tag key accepts any value, so this API does not list its values or add values to it. An owner can switch it to a list in claude.ai's settings.

- `too_many_listed_tag_values` (HTTP status 400)

  The tag key already has the maximum number of active values on its list. Archive values in claude.ai's settings first.

- `sandbox_egress_restricted` (HTTP status 403)

  The request came from a Claude sandbox with restricted network access, which is not allowed to make this request. Send it from outside the sandbox, or from a sandbox with unrestricted network access.
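
Several of these errors share HTTP status 400, so a client has to branch on `error.details.error_code` rather than on the status alone. The following is a minimal sketch: the name `explain_error` and the message wording are hypothetical, the sample body is trimmed to the documented path, and `sed` stands in for a real JSON parser.

```bash
# Hypothetical helper: prints a next step for the error body in $1.
explain_error() {
  # Assumption: the body contains a single "error_code" field.
  code=$(printf '%s' "$1" | tr -d '\n' |
    sed -n 's/.*"error_code"[[:space:]]*:[[:space:]]*"\([a-z_]*\)".*/\1/p')
  case $code in
    cmek_key_disabled) echo "Re-enable the encryption key, then retry." ;;
    invalid_tag_value) echo "Fix the value, then send it again." ;;
    tag_key_archived) echo "The key is archived; values cannot be added." ;;
    tag_key_not_list) echo "Ask an owner to switch the key to a list." ;;
    too_many_listed_tag_values) echo "Archive some values first." ;;
    sandbox_egress_restricted) echo "Send the request from outside the sandbox." ;;
    *) echo "See the general HTTP errors." ;;  # unknown or missing code
  esac
}

# prints "Ask an owner to switch the key to a list."
explain_error '{"error": {"details": {"error_code": "tag_key_not_list"}}}'
```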

## Example

```bash
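# PROJECT_TAG_KEY_ID: the tag key's ID (prefixed tkey_).
# ANTHROPIC_API_KEY: an organization-level Admin API key with the write:project_tags scope.
curl "https://api.anthropic.com/v1/organizations/apps/project_tag_keys/$PROJECT_TAG_KEY_ID/values" \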
    -H 'Content-Type: application/json' \
    -H 'anthropic-version: 2026-10-21' \
    -H 'anthropic-beta: ce-project-tags-2026-10-09' \
    -H "Authorization: Bearer $ANTHROPIC_API_KEY" \
    -d '{
          "value": "x"
        }'
```

### Response (200)

```json
{
  "archived_at": "2019-12-27T18:11:19.117Z",
  "created_at": "2019-12-27T18:11:19.117Z",
  "project_tag_key_id": "project_tag_key_id",
  "type": "project_tag_value",
  "value": "value"
}
```