---
title: Add RBAC Group Member
url: https://platform.claude.com/docs/en/api/beta/organization/rbac_groups/members/add
---

# Add RBAC Group Member

**POST** `/v1/organizations/rbac_groups/{rbac_group_id}/members`

Add a User to an RBAC Group. The API cannot modify the membership of groups provisioned by an identity provider (source type `"scim"`).

The RBAC Groups API is available to Claude Enterprise organizations only.

## Path parameters

- `rbac_group_id: string`

  ID of the RBAC Group.

## Headers

- `"anthropic-version": optional string`

  The version of the Claude API you want to use.

  Read more about [versioning and our version history](https://platform.claude.com/docs/en/api/versioning?sdk=http).

## Body parameters

- `user_id: string`

  ID of the User.
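
The two IDs travel in different parts of the request: `rbac_group_id` goes in the path and `user_id` goes in the JSON body. A minimal sketch of assembling both, assuming the IDs contain no characters that need URL or JSON escaping. The `member_url` and `member_body` helpers are hypothetical and not part of any SDK or CLI.

```bash
# Hypothetical helper: print the endpoint URL with the group ID in the path.
# Assumption: the ID contains no characters that need URL escaping.
member_url() {
  local rbac_group_id="${1:?rbac_group_id is required}"
  printf 'https://api.anthropic.com/v1/organizations/rbac_groups/%s/members\n' "$rbac_group_id"
}

# Hypothetical helper: print the JSON request body.
# Assumption: the ID contains no characters that need JSON escaping.
member_body() {
  local user_id="${1:?user_id is required}"
  printf '{"user_id": "%s"}\n' "$user_id"
}

member_url "rbac_group_012rppKaSVsmTo6NqRDXQXNF"
member_body "user_01WxYzAbCdEfGhJkMnPqRsTu"
```

The `${1:?...}` expansion makes each helper fail with an error message when its ID is empty or missing, rather than print a malformed path or body.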

## Returns

- `BetaRBACGroupMember object`

  - `type: "rbac_group_member"`

    Object type.

    For RBAC Group Members, this is always `"rbac_group_member"`.

    default: rbac_group_member

  - `created_at: string`

    RFC 3339 timestamp of when the User was added to the RBAC Group.

    format: date-time

  - `email: string`

    Email of the User.

  - `rbac_group_id: string`

    ID of the RBAC Group.

  - `user_id: string`

    ID of the User.
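
Because the response includes both IDs, a caller can check that it describes the membership that was requested. A minimal sketch, assuming every field is a plain string without escaped quotes. The `json_field` and `is_expected_member` helpers are hypothetical, and `sed` stands in for a real JSON parser.

```bash
# Hypothetical helper: print the string value of key $2 in the JSON text $1.
# Assumption: values are plain strings without escaped quotes.
json_field() {
  printf '%s\n' "$1" |
    sed -n "s/.*\"$2\"[[:space:]]*:[[:space:]]*\"\([^\"]*\)\".*/\1/p" |
    head -n 1
}

# Hypothetical helper: succeed only if response $1 is a group member object
# for group $2 and user $3.
is_expected_member() {
  [ "$(json_field "$1" type)" = "rbac_group_member" ] &&
    [ "$(json_field "$1" rbac_group_id)" = "$2" ] &&
    [ "$(json_field "$1" user_id)" = "$3" ]
}

# Sample response body, used in place of a live request.
response='{
  "created_at": "2024-10-30T23:58:27.427722Z",
  "email": "user@example.com",
  "rbac_group_id": "rbac_group_012rppKaSVsmTo6NqRDXQXNF",
  "type": "rbac_group_member",
  "user_id": "user_01WxYzAbCdEfGhJkMnPqRsTu"
}'

if is_expected_member "$response" \
    "rbac_group_012rppKaSVsmTo6NqRDXQXNF" "user_01WxYzAbCdEfGhJkMnPqRsTu"; then
  echo "added $(json_field "$response" email) at $(json_field "$response" created_at)"
fi
# prints: added user@example.com at 2024-10-30T23:58:27.427722Z
```

The `sed` pattern keeps the sketch free of dependencies; a JSON parser such as `jq` is the safer choice in real scripts.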

## Errors

In addition to the codes listed in this section, any method can return the general [HTTP errors](https://platform.claude.com/docs/en/api/errors?sdk=http).

Each code below is the value of `error.details.error_code` in the response body.

- `rbac_group_grants_owner_access` (HTTP status 400)

  A role attached to an RBAC Group in the request grants owner access, so this API does not add members to that group (directly or through an invite), remove its members, or delete it. Make the change in the organization's admin settings in Claude.

- `rbac_group_owner_access_unconfirmed` (HTTP status 400)

  The API could not finish checking whether an RBAC Group in the request grants owner access, so it made no change. Retrying the same request will not help. Make the change in the organization's admin settings in Claude.

- `sandbox_egress_restricted` (HTTP status 403)

  The request came from a Claude sandbox with restricted network access, and such a sandbox is not allowed to make this request. Send it from outside the sandbox, or from a sandbox with unrestricted network access.
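
Two of these codes share HTTP status 400, so a script needs the error code, not only the status, to tell them apart. A minimal sketch that maps each code to a next step. The `error_code` and `next_step` helpers and their messages are hypothetical, and the sample body is trimmed to the `error.details.error_code` path (an assumption; real error bodies may carry more fields).

```bash
# Hypothetical helper: print the "error_code" string found in the JSON text $1.
# Assumption: the only key with that name is error.details.error_code.
error_code() {
  printf '%s\n' "$1" |
    sed -n 's/.*"error_code"[[:space:]]*:[[:space:]]*"\([^"]*\)".*/\1/p' |
    head -n 1
}

# Hypothetical helper: print a suggested next step for the error body $1.
next_step() {
  case "$(error_code "$1")" in
    rbac_group_grants_owner_access | rbac_group_owner_access_unconfirmed)
      echo "use the organization's admin settings in Claude" ;;
    sandbox_egress_restricted)
      echo "resend from outside the restricted sandbox" ;;
    *)
      # Unknown or missing code: fall back to the general error handling.
      echo "handle as a general HTTP error" ;;
  esac
}

# Assumption: sample body trimmed to the one documented path.
body='{"error": {"details": {"error_code": "sandbox_egress_restricted"}}}'
next_step "$body"
# prints: resend from outside the restricted sandbox
```

The two owner-access codes share a branch because both are resolved in the organization's admin settings rather than through this API.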

## Example

```bash
# Requires RBAC_GROUP_ID and ANTHROPIC_API_KEY to be set in the shell.
curl "https://api.anthropic.com/v1/organizations/rbac_groups/$RBAC_GROUP_ID/members" \
    -H 'Content-Type: application/json' \
    -H 'anthropic-version: 2026-10-21' \
    -H "Authorization: Bearer $ANTHROPIC_API_KEY" \
    -d '{
          "user_id": "user_01WxYzAbCdEfGhJkMnPqRsTu"
        }'
```

### Response (200)

```json
{
  "created_at": "2024-10-30T23:58:27.427722Z",
  "email": "user@example.com",
  "rbac_group_id": "rbac_group_012rppKaSVsmTo6NqRDXQXNF",
  "type": "rbac_group_member",
  "user_id": "user_01WxYzAbCdEfGhJkMnPqRsTu"
}
```