---
title: Add Session Resource
url: https://platform.claude.com/docs/en/api/beta/sessions/resources/add
---

# Add Session Resource

**POST** `/v1/sessions/{session_id}/resources`

Adds a previously uploaded file to a session as a resource, mounted at a path in the container.

## Path parameters

- `session_id: string`

  ID of the session to add the resource to.

## Headers

- `"anthropic-version": optional string`

  The version of the Claude API you want to use.

  For details, see [versioning and version history](https://platform.claude.com/docs/en/api/versioning?sdk=http).

- `"anthropic-beta": optional array of AnthropicBeta`

  Although this header is typed as optional, this endpoint is in beta, so requests must include `managed-agents-2026-04-01` in it.

  - `string`

  - `"computer-use-2024-10-22"`

  - `"computer-use-2025-01-24"`

  - `"output-128k-2025-02-19"`

  - `"mcp-client-2025-04-04"`

  - `"mcp-client-2025-11-20"`

  - `"dev-full-thinking-2025-05-14"`

  - `"interleaved-thinking-2025-05-14"`

  - `"code-execution-2025-05-22"`

  - `"context-1m-2025-08-07"`

  - `"context-management-2025-06-27"`

  - `"model-context-window-exceeded-2025-08-26"`

  - `"fast-mode-2026-02-01"`

  - `"output-300k-2026-03-24"`

  - `"user-profiles-2026-03-24"`

  - `"user-profiles-2026-08-18"`

  - `"user-profiles-2026-09-04"`

  - `"advisor-tool-2026-03-01"`

  - `"managed-agents-2026-04-01"`

  - `"dreaming-2026-04-21"`

  - `"thinking-token-count-2026-05-13"`

  - `"server-side-fallback-2026-06-01"`

  - `"server-side-fallback-2026-07-01"`

  - `"fallback-credit-2026-06-01"`

  - `"fallback-credit-2026-07-01"`

  - `"agent-memory-2026-07-22"`

  - `"mid-conversation-tool-changes-2026-07-01"`

  - `"compact-2026-01-12"`

  - `"computer-use-2025-11-24"`

  - `"mcp-tunnels-2026-06-22"`

  - `"structured-outputs-2025-11-13"`

  - `"task-budgets-2026-03-13"`

  - `"thinking-display-updates-2026-08-18"`

  - `"mid-conversation-output-config-2026-07-01"`

  - `"thinking-binding-controls-2026-08-01"`

  - `"mid-conversation-system-clear-at-2026-08-21"`

  - `"compact-2026-09-04"`

  - `"inline-tools-2026-09-15"`

  - `"mcp-client-2026-09-15"`

  - `"ce-plugins-2026-09-01"`

  - `"spend-limit-reads-2026-09-26"`

  - `"telemetry-destinations-2026-08-11"`

  - `"webhooks-2026-10-07"`

  - `"admin-user-sign-out-2026-10-08"`

  - `"message-threads-2026-08-12"`

  - `"analytics-usage-cost-2026-08-24"`

  - `"experimental-claude-tag-2026-10-21"`

  - `"admin-ip-allowlist-2026-10-22"`

  - `"ce-claude-code-managed-settings-2026-10-06"`

  - `"ce-connectors-2026-09-16"`

  - `"ce-project-tags-2026-10-09"`

  - `"efs-2026-10-01"`

  - `"google-managed-data-controls-2026-09-01"`

  - `"mcp-client-2026-11-21"`

  - `"platform-efs-attestation-2026-11-05"`

  - `"resumption-2026-10-08"`

  - `"thinking-display-titles-2026-12-01"`

  - `"user-profiles-billing-2026-10-01"`

- `"anthropic-workspace-id": optional string`

  Selects the Workspace for this request. The value is a Workspace ID (for example, `wrkspc_011CZkZaBF1tNoB5wlCeusgy`).

  This header is needed only for credentials that can act on more than one Workspace. A credential that belongs to a specific Workspace may omit it; if the header is sent, its value must match that Workspace.
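
The header rules above can be sketched as a small shell function that always sends the required beta value and sends the Workspace header only when an ID is given. The `build_headers` helper is hypothetical, the version string is copied from the examples on this page, and joining several beta values with commas is an assumption.

```bash
# Hypothetical helper: prints one "name: value" header per line.
# Usage: build_headers [workspace_id] [extra_beta...]
build_headers() {
  local workspace_id="${1:-}"
  if [ "$#" -gt 0 ]; then shift; fi

  # The managed-agents beta is required, so it is always listed first.
  local betas="managed-agents-2026-04-01"
  local beta
  for beta in "$@"; do
    # Assumption: multiple beta values are joined with commas.
    betas="$betas,$beta"
  done

  printf 'anthropic-version: %s\n' "2026-10-21"
  printf 'anthropic-beta: %s\n' "$betas"

  # Skip the Workspace header when no ID (or an empty one) is passed.
  if [ -n "$workspace_id" ]; then
    printf 'anthropic-workspace-id: %s\n' "$workspace_id"
  fi
}

build_headers "wrkspc_011CZkZaBF1tNoB5wlCeusgy"
```

curl 7.55.0 and later can read one header per line from a file with `-H @filename`, so this output can be saved to a file and reused across requests.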

## Body parameters

- `file_id: string`

  ID of a previously uploaded file.

  minLength: 1, maxLength: 128

- `type: "file"`

- `mount_path: optional string or null`

  Mount path in the container. Defaults to `/mnt/session/uploads/<file_id>`.

  minLength: 1, maxLength: 4096
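
A minimal sketch of building the request body on the client side, applying the length limits and the default mount path listed above. The helpers `json_escape`, `build_body`, and `effective_mount_path` are hypothetical, and the escaping assumes the inputs contain no control characters such as newlines.

```bash
# Hypothetical helper: escapes backslashes and double quotes for JSON.
# Assumption: the input contains no control characters.
json_escape() {
  printf '%s' "$1" | sed -e 's/\\/\\\\/g' -e 's/"/\\"/g'
}

# Hypothetical helper: build_body <file_id> [mount_path]
build_body() {
  local file_id="${1:-}" mount_path="${2:-}"

  if [ "${#file_id}" -lt 1 ] || [ "${#file_id}" -gt 128 ]; then
    echo "file_id must be 1 to 128 characters" >&2
    return 1
  fi
  if [ "${#mount_path}" -gt 4096 ]; then
    echo "mount_path must be at most 4096 characters" >&2
    return 1
  fi

  if [ -z "$mount_path" ]; then
    # An empty string would violate minLength: 1, so leave the field out.
    printf '{"file_id":"%s","type":"file"}\n' "$(json_escape "$file_id")"
  else
    printf '{"file_id":"%s","type":"file","mount_path":"%s"}\n' \
      "$(json_escape "$file_id")" "$(json_escape "$mount_path")"
  fi
}

# Hypothetical helper: the given path, or the documented default if none.
effective_mount_path() {
  printf '%s\n' "${2:-/mnt/session/uploads/$1}"
}

build_body "file_011CNha8iCJcU1wXNR6q4V8w"
# {"file_id":"file_011CNha8iCJcU1wXNR6q4V8w","type":"file"}
effective_mount_path "file_011CNha8iCJcU1wXNR6q4V8w"
# /mnt/session/uploads/file_011CNha8iCJcU1wXNR6q4V8w
```

Leaving `mount_path` out of the body lets the server apply its own default instead of hard-coding that default in the request.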

## Returns

- `BetaManagedAgentsFileResource object`

  - `type: "file"`

  - `id: string`

  - `created_at: string`

    When the resource was created, as an RFC 3339 timestamp.

    format: date-time

  - `file_id: string`

  - `mount_path: string`

  - `updated_at: string`

    When the resource was last updated, as an RFC 3339 timestamp.

    format: date-time

## Example

```bash
curl https://api.anthropic.com/v1/sessions/$SESSION_ID/resources \
    -H 'Content-Type: application/json' \
    -H 'anthropic-version: 2026-10-21' \
    -H 'anthropic-beta: managed-agents-2026-04-01' \
    -H "Authorization: Bearer $ANTHROPIC_API_KEY" \
    -d '{
          "file_id": "file_011CNha8iCJcU1wXNR6q4V8w",
          "type": "file",
          "mount_path": "/uploads/receipt.pdf"
        }'
```

### Response (200)

```json
{
  "id": "sesrsc_011CZkZBJq5dWxk9fVLNcPht",
  "created_at": "2026-03-15T10:00:00Z",
  "file_id": "file_011CNha8iCJcU1wXNR6q4V8w",
  "mount_path": "/uploads/receipt.pdf",
  "type": "file",
  "updated_at": "2026-03-15T10:00:00Z"
}
```
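
A caller will often want the resource `id` and the `mount_path` from this response. The sketch below reads them with `sed`; the `json_field` helper is hypothetical and assumes a flat object whose values are strings without escaped quotes, as in the sample above.

```bash
# Sample response body, copied from this page.
response='{
  "id": "sesrsc_011CZkZBJq5dWxk9fVLNcPht",
  "created_at": "2026-03-15T10:00:00Z",
  "file_id": "file_011CNha8iCJcU1wXNR6q4V8w",
  "mount_path": "/uploads/receipt.pdf",
  "type": "file",
  "updated_at": "2026-03-15T10:00:00Z"
}'

# Hypothetical helper: json_field <key> <json>
# Assumption: flat JSON with string values that contain no escaped quotes.
# The opening quote in the pattern keeps "id" from matching "file_id".
json_field() {
  printf '%s\n' "$2" | sed -n "s/.*\"$1\": *\"\([^\"]*\)\".*/\1/p"
}

resource_id="$(json_field id "$response")"
mount_path="$(json_field mount_path "$response")"

echo "$resource_id"  # sesrsc_011CZkZBJq5dWxk9fVLNcPht
echo "$mount_path"   # /uploads/receipt.pdf
```

Where `jq` is installed, `jq -r '.mount_path'` is a sturdier choice because it parses the JSON instead of pattern-matching it.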

## Example (Claude Platform on AWS)

```bash
curl https://aws-external-anthropic.$AWS_REGION.api.aws/v1/sessions/$SESSION_ID/resources \
    -H 'Content-Type: application/json' \
    -H 'anthropic-version: 2026-10-21' \
    -H 'anthropic-beta: managed-agents-2026-04-01' \
    --aws-sigv4 "aws:amz:$AWS_REGION:aws-external-anthropic" \
    --user "$AWS_ACCESS_KEY_ID:$AWS_SECRET_ACCESS_KEY" \
    -H "x-amz-security-token: $AWS_SESSION_TOKEN" \
    -H "anthropic-workspace-id: $ANTHROPIC_AWS_WORKSPACE_ID" \
    -d '{
          "file_id": "file_011CNha8iCJcU1wXNR6q4V8w",
          "type": "file",
          "mount_path": "/uploads/receipt.pdf"
        }'
```

## Example (Google Cloud, Anthropic managed)

```bash
curl https://claude.googleapis.com/v1/projects/$ANTHROPIC_GOOGLE_CLOUD_PROJECT/locations/global/workspaces/$ANTHROPIC_GOOGLE_CLOUD_WORKSPACE_ID/invoke/v1/sessions/$SESSION_ID/resources \
    -H 'Content-Type: application/json' \
    -H 'anthropic-version: 2026-10-21' \
    -H 'anthropic-beta: managed-agents-2026-04-01' \
    -H "Authorization: Bearer $(gcloud auth application-default print-access-token)" \
    -d '{
          "file_id": "file_011CNha8iCJcU1wXNR6q4V8w",
          "type": "file",
          "mount_path": "/uploads/receipt.pdf"
        }'
```
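
The three examples send the same body to the same `/v1/sessions/{session_id}/resources` path and differ in their URL prefix and authentication. A script that targets more than one platform might pick the URL as sketched below. The `resources_url` helper, the platform labels (`anthropic`, `aws`, `gcp`), and the sample session ID are hypothetical; the URL templates and environment variables come from the examples above.

```bash
# Hypothetical helper: resources_url <anthropic|aws|gcp> <session_id>
# The platform labels are illustrative, not API values.
resources_url() {
  local platform="$1"
  local suffix="/v1/sessions/$2/resources"

  case "$platform" in
    anthropic)
      printf 'https://api.anthropic.com%s\n' "$suffix"
      ;;
    aws)
      # ${VAR:?} aborts with an error if the variable is unset or empty.
      printf 'https://aws-external-anthropic.%s.api.aws%s\n' \
        "${AWS_REGION:?}" "$suffix"
      ;;
    gcp)
      printf 'https://claude.googleapis.com/v1/projects/%s/locations/global/workspaces/%s/invoke%s\n' \
        "${ANTHROPIC_GOOGLE_CLOUD_PROJECT:?}" \
        "${ANTHROPIC_GOOGLE_CLOUD_WORKSPACE_ID:?}" "$suffix"
      ;;
    *)
      echo "unknown platform: $platform" >&2
      return 1
      ;;
  esac
}

# "my-session" is a placeholder, not a real session ID.
resources_url anthropic "my-session"
# https://api.anthropic.com/v1/sessions/my-session/resources
```

This covers only the URL; each platform still needs the authentication flags shown in its own example.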