---
title: Add Workspace To Service Account
url: https://platform.claude.com/docs/en/api/beta/organization/service_accounts/workspaces/add
---

# Add Workspace To Service Account

**POST** `/v1/organizations/service_accounts/{service_account_id}/workspaces`

**Requires an OAuth access token with the `org:admin` scope**, from `ant auth login --scope org:admin` or a workload identity federation rule; Admin API keys are not accepted. See [Manage WIF with the Admin API](https://platform.claude.com/docs/en/manage-claude/wif-admin-api?sdk=http).

Add a service account to a workspace with the given `workspace_role`.

This endpoint mirrors `POST /workspaces/{workspace_id}/service_accounts`,
addressed from the service-account side; both create the same membership.
If the service account is already an explicit member of the workspace, its
`workspace_role` is replaced with the value supplied here. Requests that
target an archived workspace return 400. Requests to add an archived
service account are rejected.
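
Because a repeat call replaces the role of an explicit member, the same request can both create a membership and change it. A minimal sketch follows. The helper names `add_to_workspace` and `add_then_change_role` are hypothetical, and `ANTHROPIC_API_KEY` must hold an OAuth access token with the `org:admin` scope.

```bash
# Hypothetical helper; not part of any SDK or CLI.
# ANTHROPIC_API_KEY must hold an org:admin OAuth access token.
add_to_workspace() {
  local service_account_id="$1" workspace_id="$2" role="$3"
  # -f makes curl exit non-zero on HTTP errors (status 400 and above).
  curl -fsS "https://api.anthropic.com/v1/organizations/service_accounts/${service_account_id}/workspaces" \
    -H 'Content-Type: application/json' \
    -H 'anthropic-version: 2026-10-21' \
    -H "Authorization: Bearer ${ANTHROPIC_API_KEY}" \
    -d "{\"workspace_id\": \"${workspace_id}\", \"workspace_role\": \"${role}\"}"
}

# Hypothetical helper: the first call creates the explicit membership,
# and the second call (run only if the first succeeds) replaces its role.
add_then_change_role() {
  add_to_workspace "$1" "$2" workspace_user &&
    add_to_workspace "$1" "$2" workspace_developer
}
```

For example, `add_then_change_role "$SERVICE_ACCOUNT_ID" "$WORKSPACE_ID"` should leave a single membership with the `workspace_developer` role.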

## Path parameters

- `service_account_id: string`

  Tagged ID (`svac_...`) of the service account to add.

## Headers

- `"anthropic-version": optional string`

  The version of the Claude API you want to use.

  Read more about [versioning and our version history](https://platform.claude.com/docs/en/api/versioning?sdk=http).

- `"anthropic-beta": optional array of AnthropicBeta`

  Optional header that specifies one or more beta versions to use.

  - `string`

  - `"computer-use-2024-10-22"`

  - `"computer-use-2025-01-24"`

  - `"output-128k-2025-02-19"`

  - `"mcp-client-2025-04-04"`

  - `"mcp-client-2025-11-20"`

  - `"dev-full-thinking-2025-05-14"`

  - `"interleaved-thinking-2025-05-14"`

  - `"code-execution-2025-05-22"`

  - `"context-1m-2025-08-07"`

  - `"context-management-2025-06-27"`

  - `"model-context-window-exceeded-2025-08-26"`

  - `"fast-mode-2026-02-01"`

  - `"output-300k-2026-03-24"`

  - `"user-profiles-2026-03-24"`

  - `"user-profiles-2026-08-18"`

  - `"user-profiles-2026-09-04"`

  - `"advisor-tool-2026-03-01"`

  - `"managed-agents-2026-04-01"`

  - `"dreaming-2026-04-21"`

  - `"thinking-token-count-2026-05-13"`

  - `"server-side-fallback-2026-06-01"`

  - `"server-side-fallback-2026-07-01"`

  - `"fallback-credit-2026-06-01"`

  - `"fallback-credit-2026-07-01"`

  - `"agent-memory-2026-07-22"`

  - `"mid-conversation-tool-changes-2026-07-01"`

  - `"compact-2026-01-12"`

  - `"computer-use-2025-11-24"`

  - `"mcp-tunnels-2026-06-22"`

  - `"structured-outputs-2025-11-13"`

  - `"task-budgets-2026-03-13"`

  - `"thinking-display-updates-2026-08-18"`

  - `"mid-conversation-output-config-2026-07-01"`

  - `"thinking-binding-controls-2026-08-01"`

  - `"mid-conversation-system-clear-at-2026-08-21"`

  - `"compact-2026-09-04"`

  - `"inline-tools-2026-09-15"`

  - `"mcp-client-2026-09-15"`

  - `"ce-plugins-2026-09-01"`

  - `"spend-limit-reads-2026-09-26"`

  - `"telemetry-destinations-2026-08-11"`

  - `"webhooks-2026-10-07"`

  - `"admin-user-sign-out-2026-10-08"`

  - `"message-threads-2026-08-12"`

  - `"analytics-usage-cost-2026-08-24"`

  - `"experimental-claude-tag-2026-10-21"`

  - `"admin-ip-allowlist-2026-10-22"`

  - `"ce-claude-code-managed-settings-2026-10-06"`

  - `"ce-connectors-2026-09-16"`

  - `"ce-project-tags-2026-10-09"`

  - `"efs-2026-10-01"`

  - `"google-managed-data-controls-2026-09-01"`

  - `"mcp-client-2026-11-21"`

  - `"platform-efs-attestation-2026-11-05"`

  - `"resumption-2026-10-08"`

  - `"thinking-display-titles-2026-12-01"`

  - `"user-profiles-billing-2026-10-01"`
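
Since `anthropic-beta` is an array, a raw HTTP request has to serialize several values into a header. A minimal sketch, assuming values are joined with commas in a single header: `beta_header` is a hypothetical helper, and the two values are picked from the list only for illustration, not because this endpoint needs them.

```bash
# Hypothetical helper. Assumption: multiple beta values are comma-separated.
beta_header() {
  local IFS=','
  # "$*" joins the arguments using the first character of IFS.
  printf 'anthropic-beta: %s\n' "$*"
}

beta_header webhooks-2026-10-07 efs-2026-10-01
# prints: anthropic-beta: webhooks-2026-10-07,efs-2026-10-01
```

The result can be passed to curl as `-H "$(beta_header ...)"`.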

## Body parameters

- `workspace_id: string`

  Tagged ID (`wrkspc_...`) of the workspace to add the service account to.

- `workspace_role: BetaNoBillingWorkspaceRole`

  Role to assign to the service account in this workspace.

  - `"workspace_admin"`

  - `"workspace_developer"`

  - `"workspace_restricted_developer"`

  - `"workspace_user"`
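
The request accepts only these four roles, so a script can reject anything else (such as `workspace_billing`) before sending. A minimal sketch: `membership_body` is a hypothetical helper, `wrkspc_example` is a placeholder ID, and workspace IDs are assumed to contain no characters that need JSON escaping.

```bash
# Hypothetical helper: validates the role, then prints the JSON request body.
membership_body() {
  case "$2" in
    workspace_admin | workspace_developer | workspace_restricted_developer | workspace_user) ;;
    *)
      echo "unsupported workspace_role: $2" >&2
      return 1
      ;;
  esac
  # Assumption: the workspace ID needs no JSON escaping.
  printf '{"workspace_id": "%s", "workspace_role": "%s"}\n' "$1" "$2"
}

# wrkspc_example is a placeholder, not a real workspace ID.
membership_body wrkspc_example workspace_developer
# prints: {"workspace_id": "wrkspc_example", "workspace_role": "workspace_developer"}
```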

## Returns

- `BetaServiceAccountWorkspaceMember object`

  - `type: "service_account_workspace_member"`

    default: `service_account_workspace_member`

  - `created_by_actor_id: string or null`

    Tagged ID (`user_...`/`svac_...`) of the actor who created this membership.

  - `implicit: boolean or null`

    True when this is the implicit default-workspace membership every service account has when no explicit membership exists. Implicit memberships have role `workspace_user` and cannot be removed.

  - `service_account_id: string`

    Tagged service account ID (`svac_...`).

  - `workspace_id: string`

    Tagged workspace ID (`wrkspc_...`).

  - `workspace_role: BetaWorkspaceRole`

    Role of the service account in this workspace. Service accounts cannot hold the `workspace_billing` role.

    - `"workspace_admin"`

    - `"workspace_billing"`

    - `"workspace_developer"`

    - `"workspace_restricted_developer"`

    - `"workspace_user"`
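
Because `implicit` can be `true`, `false`, or `null`, a client may want to handle all three cases. A minimal sketch using plain string matching on the flat response object: `membership_kind` and its output labels are hypothetical, and treating `null` as "unspecified" is an assumption.

```bash
# Hypothetical helper: reads a membership object on stdin and classifies it.
membership_kind() {
  local body
  # Drop whitespace so the match does not depend on JSON formatting.
  body="$(tr -d '[:space:]')"
  case "$body" in
    *'"implicit":true'*) echo implicit ;;  # default-workspace membership, cannot be removed
    *'"implicit":false'*) echo explicit ;;
    *) echo unspecified ;;                 # assumption: null or missing is left unclassified
  esac
}

# Sample input trimmed to two fields for illustration.
echo '{"implicit": true, "workspace_role": "workspace_user"}' | membership_kind
# prints: implicit
```

String matching keeps the sketch dependency-free; a JSON parser such as `jq` is more robust for real scripts.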

## Errors

Any method can also return the general [HTTP errors](https://platform.claude.com/docs/en/api/errors?sdk=http).

Each code below is the value of `error.details.error_code` in the response body.

- `sandbox_egress_restricted` (HTTP status 403)

  The request came from a Claude sandbox with restricted network access, and such sandboxes are not allowed to make this request. Send it from outside the sandbox, or from a sandbox with unrestricted network access.
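
A caller can branch on the HTTP status together with `error.details.error_code`. A minimal sketch: `explain_result` and its messages are hypothetical, the sample body is trimmed to the one error field named on this page, and an archived workspace is only one possible cause of a 400.

```bash
# Hypothetical helper: takes an HTTP status and a response body, prints a hint.
explain_result() {
  local http_status="$1" body
  # Drop whitespace so the match does not depend on JSON formatting.
  body="$(printf '%s' "$2" | tr -d '[:space:]')"
  case "${http_status}:${body}" in
    200:*) echo "ok" ;;
    403:*'"error_code":"sandbox_egress_restricted"'*)
      echo "resend from outside the restricted sandbox" ;;
    # Assumption: other causes of 400 are possible, so this is only a hint.
    400:*) echo "bad request: check whether the workspace is archived" ;;
    *) echo "HTTP ${http_status}: see the general HTTP errors" ;;
  esac
}

# Sample body trimmed to error.details.error_code for illustration.
explain_result 403 '{"error": {"details": {"error_code": "sandbox_egress_restricted"}}}'
# prints: resend from outside the restricted sandbox
```

With curl, adding `-o response.json -w '%{http_code}'` writes the body to a file and prints the status, which supplies both arguments.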

## Example

```bash
curl https://api.anthropic.com/v1/organizations/service_accounts/$SERVICE_ACCOUNT_ID/workspaces \
    -H 'Content-Type: application/json' \
    -H 'anthropic-version: 2026-10-21' \
    -H "Authorization: Bearer $ANTHROPIC_API_KEY" \
    -d '{
          "workspace_id": "workspace_id",
          "workspace_role": "workspace_admin"
        }'
```

### Response (200)

```json
{
  "created_by_actor_id": "created_by_actor_id",
  "implicit": true,
  "service_account_id": "service_account_id",
  "type": "service_account_workspace_member",
  "workspace_id": "workspace_id",
  "workspace_role": "workspace_admin"
}
```