---
title: Agents (Amazon Bedrock)
url: https://platform.claude.com/docs/en/api/beta/bedrock/agents
---

# Agents (Amazon Bedrock)

To set up the client, see [Claude Managed Agents for Amazon Bedrock](https://platform.claude.com/docs/en/managed-agents/amazon-bedrock?sdk=http).

## Create Agent

**POST** `/anthropic/v1/agents`

Creates an agent.

### Headers

- `"anthropic-version": optional string`

  The version of the Claude API you want to use.

  Read more about [versioning and our version history](https://platform.claude.com/docs/en/api/versioning?sdk=http).

- `"anthropic-beta": optional array of AnthropicBeta`

  This endpoint is in beta: requests must send `managed-agents-2026-04-01` in this header.

  - `string`

  - `"computer-use-2024-10-22"`

  - `"computer-use-2025-01-24"`

  - `"output-128k-2025-02-19"`

  - `"mcp-client-2025-04-04"`

  - `"mcp-client-2025-11-20"`

  - `"dev-full-thinking-2025-05-14"`

  - `"interleaved-thinking-2025-05-14"`

  - `"code-execution-2025-05-22"`

  - `"context-1m-2025-08-07"`

  - `"context-management-2025-06-27"`

  - `"model-context-window-exceeded-2025-08-26"`

  - `"fast-mode-2026-02-01"`

  - `"output-300k-2026-03-24"`

  - `"user-profiles-2026-03-24"`

  - `"user-profiles-2026-08-18"`

  - `"user-profiles-2026-09-04"`

  - `"advisor-tool-2026-03-01"`

  - `"managed-agents-2026-04-01"`

  - `"dreaming-2026-04-21"`

  - `"thinking-token-count-2026-05-13"`

  - `"server-side-fallback-2026-06-01"`

  - `"server-side-fallback-2026-07-01"`

  - `"fallback-credit-2026-06-01"`

  - `"fallback-credit-2026-07-01"`

  - `"agent-memory-2026-07-22"`

  - `"mid-conversation-tool-changes-2026-07-01"`

  - `"compact-2026-01-12"`

  - `"computer-use-2025-11-24"`

  - `"mcp-tunnels-2026-06-22"`

  - `"structured-outputs-2025-11-13"`

  - `"task-budgets-2026-03-13"`

  - `"thinking-display-updates-2026-08-18"`

  - `"mid-conversation-output-config-2026-07-01"`

  - `"thinking-binding-controls-2026-08-01"`

  - `"mid-conversation-system-clear-at-2026-08-21"`

  - `"compact-2026-09-04"`

  - `"inline-tools-2026-09-15"`

  - `"mcp-client-2026-09-15"`

  - `"ce-plugins-2026-09-01"`

  - `"spend-limit-reads-2026-09-26"`

  - `"telemetry-destinations-2026-08-11"`

  - `"webhooks-2026-10-07"`

  - `"admin-user-sign-out-2026-10-08"`

  - `"message-threads-2026-08-12"`

  - `"analytics-usage-cost-2026-08-24"`

  - `"experimental-claude-tag-2026-10-21"`

  - `"admin-ip-allowlist-2026-10-22"`

  - `"ce-claude-code-managed-settings-2026-10-06"`

  - `"ce-connectors-2026-09-16"`

  - `"ce-project-tags-2026-10-09"`

  - `"efs-2026-10-01"`

  - `"google-managed-data-controls-2026-09-01"`

  - `"mcp-client-2026-11-21"`

  - `"platform-efs-attestation-2026-11-05"`

  - `"resumption-2026-10-08"`

  - `"thinking-display-titles-2026-12-01"`

  - `"user-profiles-billing-2026-10-01"`
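
A minimal sketch of assembling these headers so that the required beta value is always sent. The helper `build_headers` is hypothetical. It joins several beta values with commas and sends `content-type: application/json`, and authentication is left to the client setup guide.

```python
from typing import Dict, Iterable, Optional

# Beta value this endpoint requires in every request.
REQUIRED_BETA = "managed-agents-2026-04-01"


def build_headers(
    extra_betas: Iterable[str] = (), api_version: Optional[str] = None
) -> Dict[str, str]:
    """Hypothetical helper: build the non-authentication headers."""
    # dict.fromkeys drops duplicates while keeping the original order.
    betas = list(dict.fromkeys([REQUIRED_BETA, *extra_betas]))
    headers = {
        "content-type": "application/json",  # JSON request body
        "anthropic-beta": ",".join(betas),  # comma-separated values
    }
    if api_version is not None:
        headers["anthropic-version"] = api_version
    return headers


headers = build_headers()
print(headers["anthropic-beta"])
# managed-agents-2026-04-01
```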

### Body parameters

- `execution_identity: BetaManagedAgentsBedrockExecutionIdentityParams`

  The IAM role in your account that a session of this agent can take when its create-session request names no role (see `execution_identity` on create session). Send it as an object: `{"type": "aws_role", "role_arn": "<role ARN>"}`.

  This field is required: Amazon Bedrock refuses a create-agent request that names no role, or an empty one, with a 400 error. The field does not limit the roles of the agent's sessions, because a create-session request can name another role. It is also not the execution role of the session's sandbox. Only a caller signed in as an IAM role can send a role, so only such a caller can create an agent.

  - `BetaManagedAgentsAWSRoleExecutionIdentityParams object`

    An AWS IAM role principal.

    - `type: "aws_role"`

    - `role_arn: string`

      The IAM role's ARN, e.g. `arn:aws:iam::123456789012:role/my-agent-runner`. Maximum 2048 characters.

      maxLength: 2048, pattern: `^arn:aws(-[a-z]+)*:iam::[0-9]{12}:role/[\w+=,.@/-]+$`

- `model: string or BetaManagedAgentsBedrockModelConfigParams`

  Model identifier. Amazon Bedrock takes an inference profile ID, such as `us.anthropic.claude-sonnet-5-5`. The prefix of the ID, such as `us.`, `eu.` or `global.`, decides where the model runs. Amazon Bedrock refuses these with a 400 error: a Claude model name (`claude-sonnet-5-5`), an ID with no geography prefix (`anthropic.claude-sonnet-5-5`) and an inference profile ARN. Send the inference profile ID as a string, or as `id` in an object.

  - `string`

  - `BetaManagedAgentsBedrockModelConfigParams object`

    An object that names the model and adds optional settings for how it is used.

    - `id: string`

      The inference profile ID of the model, such as `us.anthropic.claude-sonnet-5-5`.

      minLength: 1, maxLength: 256

    - `effort: optional "low" or "medium" or "high" or 2 more or BetaManagedAgentsEffortLow or BetaManagedAgentsEffortMedium or 3 more or null`

      How hard Claude works on each inference call. Accepts a bare level string (`"high"`) or `{"type": "high"}`. When omitted, the model's default level applies, if the model has one. An agent update that omits it and sends the stored model ID keeps the stored level, if the model still accepts that level.

      - `"low"`

        Low effort. Favors latency over reasoning depth.

      - `"medium"`

        Medium effort. Balances latency and reasoning depth.

      - `"high"`

        High effort. Favors reasoning depth.

      - `"xhigh"`

        Extra-high effort. Not all models accept this level.

      - `"max"`

        Maximum effort. Favors reasoning depth over latency.

      - `BetaManagedAgentsEffortLow object`

        Low effort. Favors latency over reasoning depth.

        - `type: "low"`

      - `BetaManagedAgentsEffortMedium object`

        Medium effort. Balances latency and reasoning depth.

        - `type: "medium"`

      - `BetaManagedAgentsEffortHigh object`

        High effort. Favors reasoning depth.

        - `type: "high"`

      - `BetaManagedAgentsEffortXHigh object`

        Extra-high effort. Not all models accept this level.

        - `type: "xhigh"`

      - `BetaManagedAgentsEffortMax object`

        Maximum effort. Favors reasoning depth over latency.

        - `type: "max"`

- `name: string`

  Human-readable name for the agent.

  minLength: 1, maxLength: 256

- `description: optional string or null`

  Description of what the agent does.

  maxLength: 2048

- `mcp_servers: optional array of BetaManagedAgentsGatewayMCPServerParams or null`

  MCP servers this agent connects to. Maximum 20. Names must be unique within the array. Every server must be referenced by an `mcp_toolset` in `tools`; unreferenced servers are rejected. Null is treated as an empty array.

  - `BetaManagedAgentsAWSAgentCoreGatewayMCPServerParams object`

    MCP server connection through an Amazon Bedrock AgentCore gateway.

    - `type: "aws_agentcore_gateway"`

    - `gateway_arn: string`

      ARN of the gateway. Each of an agent's servers must name a different gateway.

      minLength: 1, maxLength: 2048, pattern: `^arn:aws:bedrock-agentcore:[a-z]{2}(-[a-z]+)+-[0-9]:[0-9]{12}:gateway/([0-9a-z]-?){1,48}-[0-9a-z]{10}$`

    - `name: string`

      Unique name for this server, referenced by `mcp_toolset` configurations. 1-255 characters.

      minLength: 1, maxLength: 255

- `metadata: optional map[string]`

  Arbitrary key-value metadata. Maximum 16 pairs, with keys up to 64 characters and values up to 512 characters.

- `multiagent: optional BetaManagedAgentsBedrockMultiagentParams or null`

  Multiagent orchestration configuration. Amazon Bedrock supports only the `coordinator` type: a request with any other type fails with a 400 error.

  - `BetaManagedAgentsBedrockMultiagentCoordinatorParams object`

    A coordinator topology: the session's primary thread orchestrates work by spawning session threads, each running an agent drawn from the `agents` roster.

    - `type: "coordinator"`

    - `agents: array of BetaManagedAgentsBedrockMultiagentRosterEntryParams`

      Agents the coordinator may spawn as session threads. 1–20 entries. Each entry is an agent ID string, a versioned reference (an object with `type` set to `"agent"`, an `id`, and an optional `version`), or `{"type":"self"}` to allow recursive self-invocation. Entries must reference distinct agents (after resolving `self` and string forms), with at most one `self`. No two entries can name agents with the same name, ignoring letter case. Referenced agents must exist, must not be archived, and must not themselves have `multiagent` set (depth limit 1).

      - `string`

      - `BetaManagedAgentsAgentParams object`

        A reference to an agent. Provide a specific `version`, or use the short form `agent="agent_id"` for the most recent version.

        - `type: "agent"`

        - `id: string`

          The `agent` ID.

          minLength: 1, maxLength: 128

        - `version: optional number`

          The specific `agent` version to use. Omit to use the latest version. Must be at least 1 if specified.

          format: int32

      - `BetaManagedAgentsMultiagentSelfParams object`

        Sentinel roster entry meaning "the agent that owns this configuration". Resolved server-side to a concrete agent reference.

        - `type: "self"`

- `skills: optional array of BetaManagedAgentsSandboxSkillParams or null`

  Folders of skills available to the agent. Maximum 20. Null is treated as an empty array.

  - `BetaManagedAgentsSandboxPathSkillParams object`

    A folder in the session's sandbox that contains skills. The session's agent must have the `read` tool enabled.

    - `type: "sandbox_path"`

    - `path: string`

      Absolute path of the folder. Up to 1024 printable ASCII characters, with no `..` segment and no template variable. Must not be `/mnt/memory` or anything under it, because sessions write there.

      minLength: 1, maxLength: 1024, pattern: `^/[\x20-\x7E]*$`

  - `BetaManagedAgentsS3MountSkillParams object`

    An S3 folder that contains skills. It is mounted read-only at `mount_path` each time the session's sandbox starts. If S3 folders and files are not turned on for your account, any request that names this entry fails with a 400 error; ask your AWS contact to turn them on.

    The session's `environment_id` must name an AgentCore Runtime on platform version V2, or an endpoint of one, and that runtime's image must be able to mount S3 folders (the Claude Managed Agents for Amazon Bedrock guide shows how to build one). Otherwise the create-session request fails with a 400 error, or every start of the sandbox fails with `s3_mount_error`.

    The session's agent must have the `read` tool enabled. The sandbox's execution role, which is not the role in `execution_identity`, must be able to list and read the folder.

    - `type: "s3_mount"`

    - `mount_path: string`

      Where the folder is mounted in the sandbox: a path under `/mnt/` made of letters, digits, `.`, `_`, `-` and `/`, with no empty, `.` or `..` segment and no trailing `/`. Up to 1024 characters in total and up to 255 characters in each segment. A segment is the text between two `/` characters, or the text after the last `/`. Must not be `/mnt/workspace`, `/mnt/memory`, or anything under either.

      maxLength: 1024, pattern: `^/mnt(/[A-Za-z0-9._-]+)+$`

    - `region: string`

      AWS Region of the bucket, such as `us-east-1`.

      minLength: 1, maxLength: 32, pattern: `^[a-z]{2}(-[a-z]+)+-[0-9]+$`

    - `s3_uri: string`

      The S3 folder, as `s3://bucket/folder/` with one or more folder names. Up to 1024 characters, counted with any `{session_id}` filled in. The bucket must be a general purpose bucket, named by its bucket name rather than an access point alias. A folder name can be the template variable `{session_id}`. Send those characters as written: the service replaces them with each session's own ID when that session is created.

      maxLength: 1024, pattern: `^s3://[a-z0-9][a-z0-9.-]{1,61}[a-z0-9](/(\{session_id\}|[A-Za-z0-9][A-Za-z0-9._-]{0,254}))+/?$`

- `system: optional string or null`

  System prompt for the agent.

  maxLength: 100000

- `tools: optional array of BetaManagedAgentsBedrockAgentToolParams or null`

  Tool configurations available to the agent. Maximum 256. Null is treated as an empty array. `web_fetch` and `web_search` are not supported on Amazon Bedrock: a `configs` entry that names either fails with a 400 error.

  - `BetaManagedAgentsAgentToolset20260401Params object`

    Configuration for built-in agent tools. Use this to enable or disable groups of tools available to the agent.

    - `type: "agent_toolset_20260401"`

    - `configs: optional array of BetaManagedAgentsAgentToolConfigParams`

      Per-tool configuration overrides.

      - `BetaManagedAgentsBashToolConfigParams object`

        Configuration override for the bash tool.

        - `type: optional "bash"`

        - `name: "bash"`

          Must be "bash".

        - `enabled: optional boolean or null`

          Whether this tool is enabled and available to Claude. Overrides the `default_config` setting.

        - `permission_policy: optional BetaManagedAgentsAlwaysAllowPolicy or BetaManagedAgentsAlwaysAskPolicy or BetaManagedAgentsAutoPolicy or null`

          Permission policy for this tool. Controls whether tool calls are auto-approved or require confirmation.

          - `BetaManagedAgentsAlwaysAllowPolicy object`

            Tool calls are automatically approved without user confirmation.

            - `type: "always_allow"`

          - `BetaManagedAgentsAlwaysAskPolicy object`

            Tool calls require user confirmation before execution.

            - `type: "always_ask"`

          - `BetaManagedAgentsAutoPolicy object`

            The server decides each tool call individually. From the tool, its input, and the session content so far, it judges whether the call is safe to execute or high-risk, then allows safe calls and denies high-risk ones. If the server cannot reach a judgment, the call evaluates to ask, or for some causes to deny (for example, when the organization is out of credits or has reached a spend limit).

            - `type: "auto"`

      - `BetaManagedAgentsEditToolConfigParams object`

        Configuration override for the edit tool.

        - `type: optional "edit"`

        - `name: "edit"`

          Must be "edit".

        - `enabled: optional boolean or null`

          Whether this tool is enabled and available to Claude. Overrides the `default_config` setting.

        - `permission_policy: optional BetaManagedAgentsAlwaysAllowPolicy or BetaManagedAgentsAlwaysAskPolicy or BetaManagedAgentsAutoPolicy or null`

          Permission policy for this tool. Controls whether tool calls are auto-approved or require confirmation.

          - `BetaManagedAgentsAlwaysAllowPolicy object`

            Tool calls are automatically approved without user confirmation.

          - `BetaManagedAgentsAlwaysAskPolicy object`

            Tool calls require user confirmation before execution.

          - `BetaManagedAgentsAutoPolicy object`

            The server decides each tool call individually. From the tool, its input, and the session content so far, it judges whether the call is safe to execute or high-risk, then allows safe calls and denies high-risk ones. If the server cannot reach a judgment, the call evaluates to ask, or for some causes to deny (for example, when the organization is out of credits or has reached a spend limit).

      - `BetaManagedAgentsReadToolConfigParams object`

        Configuration override for the read tool.

        - `type: optional "read"`

        - `name: "read"`

          Must be "read".

        - `enabled: optional boolean or null`

          Whether this tool is enabled and available to Claude. Overrides the `default_config` setting.

        - `permission_policy: optional BetaManagedAgentsAlwaysAllowPolicy or BetaManagedAgentsAlwaysAskPolicy or BetaManagedAgentsAutoPolicy or null`

          Permission policy for this tool. Controls whether tool calls are auto-approved or require confirmation.

          - `BetaManagedAgentsAlwaysAllowPolicy object`

            Tool calls are automatically approved without user confirmation.

          - `BetaManagedAgentsAlwaysAskPolicy object`

            Tool calls require user confirmation before execution.

          - `BetaManagedAgentsAutoPolicy object`

            The server decides each tool call individually. From the tool, its input, and the session content so far, it judges whether the call is safe to execute or high-risk, then allows safe calls and denies high-risk ones. If the server cannot reach a judgment, the call evaluates to ask, or for some causes to deny (for example, when the organization is out of credits or has reached a spend limit).

      - `BetaManagedAgentsWriteToolConfigParams object`

        Configuration override for the write tool.

        - `type: optional "write"`

        - `name: "write"`

          Must be "write".

        - `enabled: optional boolean or null`

          Whether this tool is enabled and available to Claude. Overrides the `default_config` setting.

        - `permission_policy: optional BetaManagedAgentsAlwaysAllowPolicy or BetaManagedAgentsAlwaysAskPolicy or BetaManagedAgentsAutoPolicy or null`

          Permission policy for this tool. Controls whether tool calls are auto-approved or require confirmation.

          - `BetaManagedAgentsAlwaysAllowPolicy object`

            Tool calls are automatically approved without user confirmation.

          - `BetaManagedAgentsAlwaysAskPolicy object`

            Tool calls require user confirmation before execution.

          - `BetaManagedAgentsAutoPolicy object`

            The server decides each tool call individually. From the tool, its input, and the session content so far, it judges whether the call is safe to execute or high-risk, then allows safe calls and denies high-risk ones. If the server cannot reach a judgment, the call evaluates to ask, or for some causes to deny (for example, when the organization is out of credits or has reached a spend limit).

      - `BetaManagedAgentsGlobToolConfigParams object`

        Configuration override for the glob tool.

        - `type: optional "glob"`

        - `name: "glob"`

          Must be "glob".

        - `enabled: optional boolean or null`

          Whether this tool is enabled and available to Claude. Overrides the `default_config` setting.

        - `permission_policy: optional BetaManagedAgentsAlwaysAllowPolicy or BetaManagedAgentsAlwaysAskPolicy or BetaManagedAgentsAutoPolicy or null`

          Permission policy for this tool. Controls whether tool calls are auto-approved or require confirmation.

          - `BetaManagedAgentsAlwaysAllowPolicy object`

            Tool calls are automatically approved without user confirmation.

          - `BetaManagedAgentsAlwaysAskPolicy object`

            Tool calls require user confirmation before execution.

          - `BetaManagedAgentsAutoPolicy object`

            The server decides each tool call individually. From the tool, its input, and the session content so far, it judges whether the call is safe to execute or high-risk, then allows safe calls and denies high-risk ones. If the server cannot reach a judgment, the call evaluates to ask, or for some causes to deny (for example, when the organization is out of credits or has reached a spend limit).

      - `BetaManagedAgentsGrepToolConfigParams object`

        Configuration override for the grep tool.

        - `type: optional "grep"`

        - `name: "grep"`

          Must be "grep".

        - `enabled: optional boolean or null`

          Whether this tool is enabled and available to Claude. Overrides the `default_config` setting.

        - `permission_policy: optional BetaManagedAgentsAlwaysAllowPolicy or BetaManagedAgentsAlwaysAskPolicy or BetaManagedAgentsAutoPolicy or null`

          Permission policy for this tool. Controls whether tool calls are auto-approved or require confirmation.

          - `BetaManagedAgentsAlwaysAllowPolicy object`

            Tool calls are automatically approved without user confirmation.

          - `BetaManagedAgentsAlwaysAskPolicy object`

            Tool calls require user confirmation before execution.

          - `BetaManagedAgentsAutoPolicy object`

            The server decides each tool call individually. From the tool, its input, and the session content so far, it judges whether the call is safe to execute or high-risk, then allows safe calls and denies high-risk ones. If the server cannot reach a judgment, the call evaluates to ask, or for some causes to deny (for example, when the organization is out of credits or has reached a spend limit).

      - `BetaManagedAgentsWebFetchToolConfigParams object`

        Configuration override for the web_fetch tool.

        - `type: optional "web_fetch"`

        - `name: "web_fetch"`

          Must be "web_fetch".

        - `allowed_domains: optional array of string`

          Only fetch URLs whose host is one of these domains or a subdomain of one. Each entry is a plain hostname like `docs.example.com` (no scheme, port, or path). At most 64 entries; an empty list is rejected (omit the field instead). Cannot be combined with `blocked_domains`.

        - `blocked_domains: optional array of string`

          Never fetch URLs whose host is one of these domains or a subdomain of one. Each entry is a plain hostname like `ads.example.com` (no scheme, port, or path). At most 64 entries; an empty list is rejected (omit the field instead). Cannot be combined with `allowed_domains`.

        - `enabled: optional boolean or null`

          Whether this tool is enabled and available to Claude. Overrides the `default_config` setting.

        - `max_content_tokens: optional number or null`

          Maximum number of tokens of fetched text content to include in context per call. Does not apply to binary content such as PDFs.

          format: int32

        - `permission_policy: optional BetaManagedAgentsAlwaysAllowPolicy or BetaManagedAgentsAlwaysAskPolicy or BetaManagedAgentsAutoPolicy or null`

          Permission policy for this tool. Controls whether tool calls are auto-approved or require confirmation.

          - `BetaManagedAgentsAlwaysAllowPolicy object`

            Tool calls are automatically approved without user confirmation.

          - `BetaManagedAgentsAlwaysAskPolicy object`

            Tool calls require user confirmation before execution.

          - `BetaManagedAgentsAutoPolicy object`

            The server decides each tool call individually. From the tool, its input, and the session content so far, it judges whether the call is safe to execute or high-risk, then allows safe calls and denies high-risk ones. If the server cannot reach a judgment, the call evaluates to ask, or for some causes to deny (for example, when the organization is out of credits or has reached a spend limit).

        - `url_sources: optional BetaManagedAgentsWebFetchURLSourcesParams or null`

          Which sources contribute URLs the tool may fetch. Omit to allow every source.

          - `client_tool_results: optional BetaManagedAgentsWebFetchURLSourceToolFilterParams or null`

            Which custom tools' results contribute URLs that may be fetched: `"all"` (the default), `"none"`, or an `only` or `except` list. Each name in a list must be a custom tool in the same `tools` array.

            - `BetaManagedAgentsWebFetchURLSourceShorthand = "all" or "none"`

              String form of a `url_sources` value that has no field other than its type: `"all"` means `{"type": "all"}` and `"none"` means `{"type": "none"}`.

              - `"all"`

              - `"none"`

            - `BetaManagedAgentsWebFetchURLSourceToolFilter = BetaManagedAgentsWebFetchURLSourceAll or BetaManagedAgentsWebFetchURLSourceNone or BetaManagedAgentsWebFetchURLSourceOnly or BetaManagedAgentsWebFetchURLSourceExcept`

              Which tools' results contribute URLs that may be fetched.

              - `BetaManagedAgentsWebFetchURLSourceAll object`

                Every URL from this source may be fetched. This is the default.

                - `type: "all"`

              - `BetaManagedAgentsWebFetchURLSourceNone object`

                This source contributes no URLs that may be fetched.

                - `type: "none"`

              - `BetaManagedAgentsWebFetchURLSourceOnly object`

                Only the named tools' results contribute URLs that may be fetched.

                - `type: "only"`

                - `tools: array of BetaManagedAgentsWebFetchURLSourceToolReference`

                  The tools whose results contribute. Between 1 and 128 entries, each with a different name. An empty list is rejected; use "none" to allow no tool's results.

                  - `type: "tool_reference"`

                    Must be "tool_reference".

                  - `name: string`

                    Name of the tool. Compared exactly, so matching is case-sensitive.

                    minLength: 1, maxLength: 128

              - `BetaManagedAgentsWebFetchURLSourceExcept object`

                Every tool's results contribute URLs that may be fetched, except the named tools' results.

                - `type: "except"`

                - `tools: array of BetaManagedAgentsWebFetchURLSourceToolReference`

                  The tools whose results do not contribute. Between 1 and 128 entries, each with a different name. An empty list is rejected; use "all" to leave out no tool's results.

                  - `type: "tool_reference"`

                    Must be "tool_reference".

                  - `name: string`

                    Name of the tool. Compared exactly, so matching is case-sensitive.

                    minLength: 1, maxLength: 128

          - `server_tool_results: optional BetaManagedAgentsWebFetchURLSourceToolFilterParams or null`

            Which of the `web_search` and `web_fetch` tools' results contribute URLs that may be fetched: `"all"` (the default), `"none"`, or an `only` or `except` list. Each name in a list must be `"web_search"` or `"web_fetch"`.

          - `user_input: optional BetaManagedAgentsWebFetchURLSourceUserInputParams or null`

            Whether URLs in the text of user messages may be fetched: "all" (the default) or "none".

            - `BetaManagedAgentsWebFetchURLSourceShorthand = "all" or "none"`

              String form of a `url_sources` value that has no field other than its type: `"all"` means `{"type": "all"}` and `"none"` means `{"type": "none"}`.

            - `BetaManagedAgentsWebFetchURLSourceUserInput = BetaManagedAgentsWebFetchURLSourceAll or BetaManagedAgentsWebFetchURLSourceNone`

              Whether URLs in the text of user messages may be fetched.

              - `BetaManagedAgentsWebFetchURLSourceAll object`

                Every URL from this source may be fetched. This is the default.

              - `BetaManagedAgentsWebFetchURLSourceNone object`

                This source contributes no URLs that may be fetched.

      - `BetaManagedAgentsWebSearchToolConfigParams object`

        Configuration override for the web_search tool.

        - `type: optional "web_search"`

        - `name: "web_search"`

          Must be "web_search".

        - `allowed_domains: optional array of string`

          Only return search results whose host is one of these domains or a subdomain of one. Each entry is a plain hostname like `docs.example.com` (no scheme or port; an optional path suffix is accepted). At most 64 entries; an empty list is rejected (omit the field instead). Cannot be combined with `blocked_domains`.

        - `blocked_domains: optional array of string`

          Never return search results whose host is one of these domains or a subdomain of one. Each entry is a plain hostname like `ads.example.com` (no scheme or port; an optional path suffix is accepted). At most 64 entries; an empty list is rejected (omit the field instead). Cannot be combined with `allowed_domains`.

        - `enabled: optional boolean or null`

          Whether this tool is enabled and available to Claude. Overrides the `default_config` setting.

        - `permission_policy: optional BetaManagedAgentsAlwaysAllowPolicy or BetaManagedAgentsAlwaysAskPolicy or BetaManagedAgentsAutoPolicy or null`

          Permission policy for this tool. Controls whether tool calls are auto-approved or require confirmation.

          - `BetaManagedAgentsAlwaysAllowPolicy object`

            Tool calls are automatically approved without user confirmation.

          - `BetaManagedAgentsAlwaysAskPolicy object`

            Tool calls require user confirmation before execution.

          - `BetaManagedAgentsAutoPolicy object`

            The server decides each tool call individually. From the tool, its input, and the session content so far, it judges whether the call is safe to execute or high-risk, then allows safe calls and denies high-risk ones. If the server cannot reach a judgment, the call evaluates to ask, or for some causes to deny (for example, when the organization is out of credits or has reached a spend limit).

        - `user_location: optional BetaManagedAgentsUserLocation or null`

          Approximate user location for search result localization.

          - `type: "approximate"`

            Location precision. Only "approximate" is supported.

          - `city: optional string or null`

            City name.

            minLength: 1, maxLength: 255

          - `country: optional string or null`

            Two-letter ISO 3166-1 country code, uppercase.

            pattern: `^[A-Z]{2}$`

          - `region: optional string or null`

            Region or state name.

            minLength: 1, maxLength: 255

          - `timezone: optional string or null`

            IANA timezone identifier, e.g. "America/Los_Angeles".

            minLength: 1, maxLength: 255

    - `default_config: optional BetaManagedAgentsAgentToolsetDefaultConfigParams or null`

      Default configuration applied to all tools in this set.

      - `enabled: optional boolean or null`

        Whether tools are enabled and available to Claude by default. Defaults to true if not specified.

      - `permission_policy: optional BetaManagedAgentsAlwaysAllowPolicy or BetaManagedAgentsAlwaysAskPolicy or BetaManagedAgentsAutoPolicy or null`

        Default permission policy for tools. Controls whether tool calls are auto-approved or require confirmation.

        - `BetaManagedAgentsAlwaysAllowPolicy object`

          Tool calls are automatically approved without user confirmation.

        - `BetaManagedAgentsAlwaysAskPolicy object`

          Tool calls require user confirmation before execution.

        - `BetaManagedAgentsAutoPolicy object`

          The server decides each tool call individually. From the tool, its input, and the session content so far, it judges whether the call is safe to execute or high-risk, then allows safe calls and denies high-risk ones. If the server cannot reach a judgment, the call evaluates to ask, or for some causes to deny (for example, when the organization is out of credits or has reached a spend limit).

  - `BetaManagedAgentsMCPToolsetParams object`

    Configuration for tools from an MCP server defined in `mcp_servers`.

    - `type: "mcp_toolset"`

    - `mcp_server_name: string`

      Name of the MCP server. Must match a server name from the `mcp_servers` array. 1-255 characters.

      minLength: 1, maxLength: 255

    - `configs: optional array of BetaManagedAgentsMCPToolConfigParams`

      Per-tool configuration overrides.

      - `name: string`

        Name of the MCP tool to configure. 1-128 characters.

        minLength: 1, maxLength: 128

      - `enabled: optional boolean or null`

        Whether this tool is enabled. Overrides the `default_config` setting.

      - `permission_policy: optional BetaManagedAgentsAlwaysAllowPolicy or BetaManagedAgentsAlwaysAskPolicy or BetaManagedAgentsAutoPolicy or null`

        Permission policy for this tool. Overrides the `default_config` setting.

        - `BetaManagedAgentsAlwaysAllowPolicy object`

          Tool calls are automatically approved without user confirmation.

        - `BetaManagedAgentsAlwaysAskPolicy object`

          Tool calls require user confirmation before execution.

        - `BetaManagedAgentsAutoPolicy object`

          The server decides each tool call individually. From the tool, its input, and the session content so far, it judges whether the call is safe to execute or high-risk: a safe call evaluates to allow, and a high-risk call evaluates to deny. A call the server cannot judge evaluates to ask, or to deny for some causes, such as when the organization is out of credits or has reached a spend limit.

    - `default_config: optional BetaManagedAgentsMCPToolsetDefaultConfigParams or null`

      Default configuration for all tools from this server.

      - `enabled: optional boolean or null`

        Whether tools are enabled by default. Defaults to `true` if not specified.

      - `permission_policy: optional BetaManagedAgentsAlwaysAllowPolicy or BetaManagedAgentsAlwaysAskPolicy or BetaManagedAgentsAutoPolicy or null`

        Default permission policy for tools from this server.

        - `BetaManagedAgentsAlwaysAllowPolicy object`

          Tool calls are automatically approved without user confirmation.

        - `BetaManagedAgentsAlwaysAskPolicy object`

          Tool calls require user confirmation before execution.

        - `BetaManagedAgentsAutoPolicy object`

          The server decides each tool call individually. From the tool, its input, and the session content so far, it judges whether the call is safe to execute or high-risk: a safe call evaluates to allow, and a high-risk call evaluates to deny. A call the server cannot judge evaluates to ask, or to deny for some causes, such as when the organization is out of credits or has reached a spend limit.

  - `BetaManagedAgentsCustomToolParams object`

    A custom tool that is run by the API client rather than by the agent. Calls reach the client as `agent.custom_tool_use` events, and each event tells the client what to do next. The tool's `permission_policy` sets how the server decides each call: it allows the call (`always_allow`), asks for a `user.tool_confirmation` first (`always_ask`), or judges each call individually and allows it, asks for confirmation, or denies it (`auto`).

    - `type: "custom"`

    - `description: string`

      Description of what the tool does, shown to the agent to help it decide when to use the tool.

      minLength: 1

    - `input_schema: BetaManagedAgentsCustomToolInputSchema`

      JSON Schema defining the expected input parameters for the tool.

      - `type: "object"`

      - `properties: optional map[unknown] or null`

      - `required: optional array of string or null`

    - `name: string`

      Unique name for the tool. 1-128 characters; letters, digits, underscores, and hyphens.

      minLength: 1, maxLength: 128, pattern: ^[a-zA-Z0-9_-]{1,128}$

    - `permission_policy: optional BetaManagedAgentsAlwaysAllowPolicy or BetaManagedAgentsAlwaysAskPolicy or BetaManagedAgentsAutoPolicy or null`

      Permission policy for this tool, evaluated by the server for each call. The decision is in `evaluated_permission` on the call's `agent.custom_tool_use` event. On allow, the client runs the tool and sends `user.custom_tool_result`. On ask, the client first answers with a `user.tool_confirmation` that names the event ID; if it allowed the call, it then runs the tool and sends `user.custom_tool_result` for the same ID. On deny, the client does not run the tool: the server itself closes the call with an error result, any result the client sends for that ID has no effect, and the agent continues. Defaults to `always_allow`.

      - `BetaManagedAgentsAlwaysAllowPolicy object`

        Tool calls are automatically approved without user confirmation.

      - `BetaManagedAgentsAlwaysAskPolicy object`

        Tool calls require user confirmation before execution.

      - `BetaManagedAgentsAutoPolicy object`

        The server decides each tool call individually. From the tool, its input, and the session content so far, it judges whether the call is safe to execute or high-risk: a safe call evaluates to allow, and a high-risk call evaluates to deny. A call the server cannot judge evaluates to ask, or to deny for some causes, such as when the organization is out of credits or has reached a spend limit.

  - `BetaManagedAgentsMemoryToolset20261030Params object`

    Gives an agent the memory tools, through which it reads and writes the memory stores attached to its session. An entry with `type` alone enables every memory tool with `always_allow`.

    A thread is offered a memory tool only if its own agent's entry enables the tool and the session has a `memory_store` resource. A tool that writes also needs a store attached as `read_write`.

    - `type: "memory_toolset_20261030"`

    - `configs: optional array of BetaManagedAgentsMemoryToolConfigParams or null`

      Per-tool configuration overrides. Null is treated as an empty array.

      - `type: optional BetaManagedAgentsMemoryToolName`

        Optional. Must equal `name`.

        - `"memory_list"`

        - `"memory_read"`

        - `"memory_search"`

        - `"memory_write"`

        - `"memory_str_replace"`

        - `"memory_append"`

        - `"memory_delete"`

      - `name: BetaManagedAgentsMemoryToolName`

        The memory tool this entry configures. At most one entry per tool.

      - `enabled: optional boolean or null`

        Whether this tool is enabled and available to Claude. Overrides the `default_config` setting.

      - `permission_policy: optional BetaManagedAgentsAlwaysAllowPolicy or BetaManagedAgentsAlwaysAskPolicy or BetaManagedAgentsAutoPolicy or null`

        Permission policy for this tool. Overrides the `default_config` setting.

        - `BetaManagedAgentsAlwaysAllowPolicy object`

          Tool calls are automatically approved without user confirmation.

        - `BetaManagedAgentsAlwaysAskPolicy object`

          Tool calls require user confirmation before execution.

        - `BetaManagedAgentsAutoPolicy object`

          The server decides each tool call individually. From the tool, its input, and the session content so far, it judges whether the call is safe to execute or high-risk: a safe call evaluates to allow, and a high-risk call evaluates to deny. A call the server cannot judge evaluates to ask, or to deny for some causes, such as when the organization is out of credits or has reached a spend limit.

    - `default_config: optional BetaManagedAgentsAgentToolsetDefaultConfigParams or null`

      Default configuration applied to all tools in this set. Defaults: `enabled` true, `permission_policy` `always_allow`.
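
The sketch below combines the MCP, custom, and memory tool entries described above and shows how a per-tool `configs` entry overrides `default_config`. The server name `docs_gateway`, the tools `search_docs`, `delete_doc`, and `lookup_order`, and both helper functions are hypothetical. The four tools in `WRITING_TOOLS` are the memory tools that write.

```python
# Hypothetical server and tool names; entry shapes follow the parameters above.
mcp_toolset = {
    "type": "mcp_toolset",
    "mcp_server_name": "docs_gateway",  # must match a name in mcp_servers
    "default_config": {"enabled": True, "permission_policy": {"type": "always_ask"}},
    "configs": [
        {"name": "search_docs", "permission_policy": {"type": "always_allow"}},
        {"name": "delete_doc", "enabled": False},
    ],
}
custom_tool = {
    "type": "custom",
    "name": "lookup_order",
    "description": "Look up an order by its ID.",
    "input_schema": {
        "type": "object",
        "properties": {"order_id": {"type": "string"}},
        "required": ["order_id"],
    },
    "permission_policy": {"type": "auto"},
}
memory_toolset = {
    "type": "memory_toolset_20261030",
    "configs": [{"name": "memory_delete", "enabled": False}],
}
tools = [mcp_toolset, custom_tool, memory_toolset]

# The memory tools that write, which need a read_write store.
WRITING_TOOLS = {"memory_write", "memory_str_replace", "memory_append", "memory_delete"}


def effective_setting(toolset, tool_name, key, fallback):
    """Hypothetical helper: per-tool override, then default_config, then fallback."""
    for entry in toolset.get("configs") or []:
        if entry["name"] == tool_name and key in entry:
            return entry[key]
    return (toolset.get("default_config") or {}).get(key, fallback)


def memory_tool_offered(toolset, tool_name, store_modes):
    """Hypothetical helper: store_modes holds the access mode of each attached store."""
    if not effective_setting(toolset, tool_name, "enabled", True):
        return False  # the agent's own entry disables the tool
    if not store_modes:
        return False  # the session has no memory_store resource
    return tool_name not in WRITING_TOOLS or "read_write" in store_modes


print(effective_setting(mcp_toolset, "search_docs", "permission_policy", None))
# {'type': 'always_allow'}
print(memory_tool_offered(memory_toolset, "memory_delete", ["read_write"]))
# False
```

Setting `always_ask` as the MCP default and relaxing it for one tool keeps confirmation on for every tool on that server without its own override.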

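The allow, ask, and deny paths of a custom tool's `permission_policy` can be sketched as a client-side handler. This is a minimal sketch: the `send`, `approve`, and `run_tool` callbacks are hypothetical. The event carries `id`, `name`, and `input` fields, and `evaluated_permission`, when present, is `allow`, `ask`, or `deny`.

```python
def handle_custom_tool_use(event, send, approve, run_tool):
    """Respond to one agent.custom_tool_use event.

    Hypothetical callbacks:
      send(event_type, event_id, value) delivers an event to the session,
      approve(event) returns True if the call should go ahead,
      run_tool(name, tool_input) executes the tool on the client.
    """
    decision = event["evaluated_permission"]

    if decision == "deny":
        return  # the server closes the call itself, so send nothing
    if decision == "ask":
        allowed = approve(event)
        # The confirmation goes out before the tool runs.
        send("user.tool_confirmation", event["id"], "allow" if allowed else "deny")
        if not allowed:
            return
    elif decision != "allow":
        raise ValueError(f"unexpected decision: {decision!r}")

    output = run_tool(event["name"], event["input"])
    send("user.custom_tool_result", event["id"], output)


sent = []
handle_custom_tool_use(
    {  # placeholder event
        "id": "example-event-id",
        "name": "lookup_order",
        "input": {"order_id": "A1"},
        "evaluated_permission": "ask",
    },
    send=lambda kind, event_id, value: sent.append((kind, event_id, value)),
    approve=lambda event: True,
    run_tool=lambda name, tool_input: "shipped",
)
print([kind for kind, _, _ in sent])
# ['user.tool_confirmation', 'user.custom_tool_result']
```
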
### Returns

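The `url_sources` field of the returned `web_fetch` configuration uses four filter types (`all`, `none`, `only`, `except`), with null meaning unrestricted. One way to interpret them on the client is sketched here; the `results_contribute` helper and the tool name `lookup_order` are hypothetical, and the server's own check is not shown.

```python
def results_contribute(url_sources, source, tool_name):
    """Hypothetical helper: may web_fetch use URLs from this tool's results?

    source is "client_tool_results" or "server_tool_results".
    """
    if url_sources is None:
        return True  # null allows every source
    tool_filter = url_sources[source]
    if tool_filter is None or tool_filter["type"] == "all":
        return True
    if tool_filter["type"] == "none":
        return False

    # Names are compared exactly, so the match is case-sensitive.
    named = tool_name in {ref["name"] for ref in tool_filter["tools"]}
    if tool_filter["type"] == "only":
        return named
    if tool_filter["type"] == "except":
        return not named
    raise ValueError(f"unexpected filter type: {tool_filter['type']!r}")


# Placeholder value in the object form.
url_sources = {
    "client_tool_results": {
        "type": "only",
        "tools": [{"type": "tool_reference", "name": "lookup_order"}],
    },
    "server_tool_results": None,
    "user_input": {"type": "none"},
}

print(results_contribute(url_sources, "client_tool_results", "lookup_order"))  # True
print(results_contribute(url_sources, "client_tool_results", "Lookup_Order"))  # False
print(results_contribute(url_sources, "server_tool_results", "web_search"))  # True
```
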
- `BetaManagedAgentsBedrockAgent object`

  A Managed Agents `agent` on Amazon Bedrock.

  - `type: "agent"`

  - `id: string`

    Unique identifier of the agent.

    pattern: ^agent_(local_)?01[1-9A-HJ-NP-Za-km-z]{22}$

  - `archived_at: string or null`

    When the agent was archived. Null if not archived.

    format: date-time

  - `created_at: string`

    When version 1 was created. The same on every version.

    format: date-time

  - `created_by: BetaManagedAgentsCallerIdentity or null`

    The caller that created the agent. The same on every version. Null when no creator was recorded.

    - `BetaManagedAgentsPersonActor object`

      A person who signed in through an identity provider.

      - `type: "person_actor"`

      - `issuer: string`

        The person's identity provider.

        maxLength: 512

      - `subject: string`

        The person's subject at that identity provider.

        maxLength: 1024

    - `BetaManagedAgentsRoleActor object`

      An IAM role.

      - `type: "role_actor"`

      - `arn: string`

        The IAM role's ARN.

        maxLength: 768

      - `role_id: string`

        The IAM role's unique ID.

        maxLength: 128

    - `BetaManagedAgentsIAMUserActor object`

      An IAM user.

      - `type: "iam_user_actor"`

      - `arn: string`

        The IAM user's ARN at the time of the request. Renaming the user changes its ARN but not its ID.

        maxLength: 768

      - `iam_user_id: string`

        The IAM user's unique ID.

        maxLength: 128

    - `BetaManagedAgentsRootUserActor object`

      The root user of an AWS account.

      - `type: "root_user_actor"`

      - `arn: string`

        The root user's ARN.

        maxLength: 768

  - `description: string or null`

    Description of what the agent does. Null until set.

  - `mcp_servers: array of BetaManagedAgentsGatewayMCPServer`

    MCP servers the agent connects to.

    - `BetaManagedAgentsAWSAgentCoreGatewayMCPServer object`

      MCP server connection through an Amazon Bedrock AgentCore gateway, as returned in API responses.

      - `type: "aws_agentcore_gateway"`

      - `gateway_arn: string`

        ARN of the gateway.

      - `name: string`

        Unique name of this server, referenced by `mcp_toolset` configurations.

  - `metadata: map[string]`

    Arbitrary key-value metadata.

  - `model: BetaManagedAgentsModelConfig`

    Model the agent uses.

    - `id: BetaManagedAgentsModel`

      The model that powers the agent.

      See [models](https://docs.anthropic.com/en/docs/models-overview) for additional details and options.

      - `"claude-opus-5-6"`

        Powerful intelligence for coding, knowledge work, and long-running agents

      - `"claude-sonnet-5-6"`

        Efficient model for coding and agents

      - `"claude-fable-5-2"`

        Built for the most ambitious work in coding, enterprise workflows, and the sciences

      - `"claude-haiku-5-5"`

        Fastest model for high-volume, real-time tasks

      - `"claude-sonnet-5-5"`

        Efficient model for coding and agents

      - `"claude-opus-5-5"`

        Powerful intelligence for coding, knowledge work, and long-running agents

      - `"claude-fable-5-1"`

        Frontier intelligence for ambitious tasks across coding, scientific discovery, and enterprise workflows

      - `"claude-sonnet-5"`

        Efficient model for coding and agents

      - `"claude-fable-5"`

        Next generation of intelligence for the hardest knowledge work and coding problems

      - `"claude-opus-5"`

        Powerful intelligence for long-running agents and coding

      - `"claude-opus-4-8"`

        Powerful intelligence for long-running agents and coding

      - `"claude-opus-4-7"`

        Powerful intelligence for long-running agents and coding

      - `"claude-opus-4-6"`

        Powerful intelligence for long-running agents and coding

      - `"claude-sonnet-4-6"`

        Best combination of speed and intelligence

      - `"claude-haiku-4-5"`

      - `"claude-haiku-4-5-20251001"`

      - `"claude-opus-4-5"`

        **Deprecated**: Will reach end-of-life on January 22, 2027. Please migrate to `claude-opus-5-5`. See [model deprecations](https://docs.anthropic.com/en/docs/resources/model-deprecations) for more information.

        Powerful intelligence for long-running agents and coding

      - `"claude-opus-4-5-20251101"`

        **Deprecated**: Will reach end-of-life on January 22, 2027. Please migrate to `claude-opus-5-5`. See [model deprecations](https://docs.anthropic.com/en/docs/resources/model-deprecations) for more information.

        Powerful intelligence for long-running agents and coding

      - `string`

    - `effort: optional BetaManagedAgentsEffortLow or BetaManagedAgentsEffortMedium or BetaManagedAgentsEffortHigh or 2 more`

      How hard Claude works on each inference call. One of `low`, `medium`, `high`, `xhigh`, `max`. Always present; resolved to the per-model default at save time when not supplied.

      - `BetaManagedAgentsEffortLow object`

        Low effort. Favors latency over reasoning depth.

        - `type: "low"`

      - `BetaManagedAgentsEffortMedium object`

        Medium effort. Balances latency and reasoning depth.

        - `type: "medium"`

      - `BetaManagedAgentsEffortHigh object`

        High effort. Favors reasoning depth.

        - `type: "high"`

      - `BetaManagedAgentsEffortXHigh object`

        Extra-high effort. Not all models accept this level.

        - `type: "xhigh"`

      - `BetaManagedAgentsEffortMax object`

        Maximum effort. Favors reasoning depth over latency.

        - `type: "max"`

    - `inference_geo: optional string`

      Geographic region for model inference. When unset, requests fall back to the workspace's `default_inference_geo`.

    - `speed: optional "standard" or "fast"`

      Inference speed mode. `fast` provides significantly faster output token generation at premium pricing. Defaults to `standard`. Not all models support `fast`; invalid combinations are rejected at create time.

      - `"standard"`

      - `"fast"`

  - `multiagent: BetaManagedAgentsBedrockMultiagent or null`

    Multiagent orchestration configuration. Null when the agent is single-threaded.

    - `BetaManagedAgentsBedrockMultiagentCoordinator object`

      Resolved coordinator topology with a concrete agent roster.

      - `type: "coordinator"`

      - `agents: array of BetaManagedAgentsBedrockMultiagentRosterEntry`

        Agents the coordinator may spawn as session threads, each resolved to a specific version.

        - `BetaManagedAgentsAgentReference object`

          A resolved agent reference with a concrete version.

          - `type: "agent"`

          - `id: string`

          - `version: number`

            format: int32

  - `name: string`

    Human-readable name of the agent.

  - `resource_arn: string or null`

    ARN of the agent itself, not of an IAM role. It never changes. Null for an agent that was created without one.

    maxLength: 512

  - `skills: array of BetaManagedAgentsSandboxSkill`

    Folders of skills available to the agent.

    - `BetaManagedAgentsSandboxPathSkill object`

      A folder in the session's sandbox that contains skills, as returned in API responses.

      - `type: "sandbox_path"`

      - `path: string`

        Absolute path of the folder.

    - `BetaManagedAgentsS3MountSkill object`

      An S3 folder that contains skills, as returned in API responses.

      - `type: "s3_mount"`

      - `mount_path: string`

        Where the folder is mounted in the sandbox.

      - `region: string`

        AWS Region of the bucket.

      - `s3_uri: string`

        The S3 folder, with exactly one trailing `/`. `{session_id}` is returned as written.

  - `system: string or null`

    System prompt. Null until set.

  - `tools: array of BetaManagedAgentsBedrockAgentTool`

    Tool configurations available to the agent, with every default filled in.

    - `BetaManagedAgentsAgentToolset20260401 object`

      - `type: "agent_toolset_20260401"`

      - `configs: array of BetaManagedAgentsAgentToolConfig`

        - `BetaManagedAgentsBashToolConfig object`

          Configuration for the bash tool.

          - `type: "bash"`

          - `enabled: boolean`

          - `name: "bash"`

          - `permission_policy: BetaManagedAgentsAlwaysAllowPolicy or BetaManagedAgentsAlwaysAskPolicy or BetaManagedAgentsAutoPolicy`

            Permission policy for tool execution.

            - `BetaManagedAgentsAlwaysAllowPolicy object`

              Tool calls are automatically approved without user confirmation.

              - `type: "always_allow"`

            - `BetaManagedAgentsAlwaysAskPolicy object`

              Tool calls require user confirmation before execution.

              - `type: "always_ask"`

            - `BetaManagedAgentsAutoPolicy object`

              The server decides each tool call individually. From the tool, its input, and the session content so far, it judges whether the call is safe to execute or high-risk: a safe call evaluates to allow, and a high-risk call evaluates to deny. A call the server cannot judge evaluates to ask, or to deny for some causes, such as when the organization is out of credits or has reached a spend limit.

              - `type: "auto"`

        - `BetaManagedAgentsEditToolConfig object`

          Configuration for the edit tool.

          - `type: "edit"`

          - `enabled: boolean`

          - `name: "edit"`

          - `permission_policy: BetaManagedAgentsAlwaysAllowPolicy or BetaManagedAgentsAlwaysAskPolicy or BetaManagedAgentsAutoPolicy`

            Permission policy for tool execution.

            - `BetaManagedAgentsAlwaysAllowPolicy object`

              Tool calls are automatically approved without user confirmation.

            - `BetaManagedAgentsAlwaysAskPolicy object`

              Tool calls require user confirmation before execution.

            - `BetaManagedAgentsAutoPolicy object`

              The server decides each tool call individually. From the tool, its input, and the session content so far, it judges whether the call is safe to execute or high-risk: a safe call evaluates to allow, and a high-risk call evaluates to deny. A call the server cannot judge evaluates to ask, or to deny for some causes, such as when the organization is out of credits or has reached a spend limit.

        - `BetaManagedAgentsReadToolConfig object`

          Configuration for the read tool.

          - `type: "read"`

          - `enabled: boolean`

          - `name: "read"`

          - `permission_policy: BetaManagedAgentsAlwaysAllowPolicy or BetaManagedAgentsAlwaysAskPolicy or BetaManagedAgentsAutoPolicy`

            Permission policy for tool execution.

            - `BetaManagedAgentsAlwaysAllowPolicy object`

              Tool calls are automatically approved without user confirmation.

            - `BetaManagedAgentsAlwaysAskPolicy object`

              Tool calls require user confirmation before execution.

            - `BetaManagedAgentsAutoPolicy object`

              The server decides each tool call individually. From the tool, its input, and the session content so far, it judges whether the call is safe to execute or high-risk: a safe call evaluates to allow, and a high-risk call evaluates to deny. A call the server cannot judge evaluates to ask, or to deny for some causes, such as when the organization is out of credits or has reached a spend limit.

        - `BetaManagedAgentsWriteToolConfig object`

          Configuration for the write tool.

          - `type: "write"`

          - `enabled: boolean`

          - `name: "write"`

          - `permission_policy: BetaManagedAgentsAlwaysAllowPolicy or BetaManagedAgentsAlwaysAskPolicy or BetaManagedAgentsAutoPolicy`

            Permission policy for tool execution.

            - `BetaManagedAgentsAlwaysAllowPolicy object`

              Tool calls are automatically approved without user confirmation.

            - `BetaManagedAgentsAlwaysAskPolicy object`

              Tool calls require user confirmation before execution.

            - `BetaManagedAgentsAutoPolicy object`

              The server decides each tool call individually. From the tool, its input, and the session content so far, it judges whether the call is safe to execute or high-risk: a safe call evaluates to allow, and a high-risk call evaluates to deny. A call the server cannot judge evaluates to ask, or to deny for some causes, such as when the organization is out of credits or has reached a spend limit.

        - `BetaManagedAgentsGlobToolConfig object`

          Configuration for the glob tool.

          - `type: "glob"`

          - `enabled: boolean`

          - `name: "glob"`

          - `permission_policy: BetaManagedAgentsAlwaysAllowPolicy or BetaManagedAgentsAlwaysAskPolicy or BetaManagedAgentsAutoPolicy`

            Permission policy for tool execution.

            - `BetaManagedAgentsAlwaysAllowPolicy object`

              Tool calls are automatically approved without user confirmation.

            - `BetaManagedAgentsAlwaysAskPolicy object`

              Tool calls require user confirmation before execution.

            - `BetaManagedAgentsAutoPolicy object`

              The server decides each tool call individually. From the tool, its input, and the session content so far, it judges whether the call is safe to execute or high-risk: a safe call evaluates to allow, and a high-risk call evaluates to deny. A call the server cannot judge evaluates to ask, or to deny for some causes, such as when the organization is out of credits or has reached a spend limit.

        - `BetaManagedAgentsGrepToolConfig object`

          Configuration for the grep tool.

          - `type: "grep"`

          - `enabled: boolean`

          - `name: "grep"`

          - `permission_policy: BetaManagedAgentsAlwaysAllowPolicy or BetaManagedAgentsAlwaysAskPolicy or BetaManagedAgentsAutoPolicy`

            Permission policy for tool execution.

            - `BetaManagedAgentsAlwaysAllowPolicy object`

              Tool calls are automatically approved without user confirmation.

            - `BetaManagedAgentsAlwaysAskPolicy object`

              Tool calls require user confirmation before execution.

            - `BetaManagedAgentsAutoPolicy object`

              The server decides each tool call individually. From the tool, its input, and the session content so far, it judges whether the call is safe to execute or high-risk: a safe call evaluates to allow, and a high-risk call evaluates to deny. A call the server cannot judge evaluates to ask, or to deny for some causes, such as when the organization is out of credits or has reached a spend limit.

        - `BetaManagedAgentsWebFetchToolConfig object`

          Configuration for the `web_fetch` tool.

          - `type: "web_fetch"`

          - `enabled: boolean`

          - `name: "web_fetch"`

          - `permission_policy: BetaManagedAgentsAlwaysAllowPolicy or BetaManagedAgentsAlwaysAskPolicy or BetaManagedAgentsAutoPolicy`

            Permission policy for tool execution.

            - `BetaManagedAgentsAlwaysAllowPolicy object`

              Tool calls are automatically approved without user confirmation.

            - `BetaManagedAgentsAlwaysAskPolicy object`

              Tool calls require user confirmation before execution.

            - `BetaManagedAgentsAutoPolicy object`

              The server decides each tool call individually. From the tool, its input, and the session content so far, it judges whether the call is safe to execute or high-risk: a safe call evaluates to allow, and a high-risk call evaluates to deny. A call the server cannot judge evaluates to ask, or to deny for some causes, such as when the organization is out of credits or has reached a spend limit.

          - `url_sources: BetaManagedAgentsWebFetchURLSources or null`

            Which sources contribute URLs the tool may fetch, always in the object form. Null when not set, which allows every source.

            - `client_tool_results: BetaManagedAgentsWebFetchURLSourceToolFilter or null`

              Which custom tools' results contribute URLs that may be fetched. Null when not set, which allows every custom tool's results.

              - `BetaManagedAgentsWebFetchURLSourceAll object`

                Every URL from this source may be fetched. This is the default.

                - `type: "all"`

              - `BetaManagedAgentsWebFetchURLSourceNone object`

                This source contributes no URLs that may be fetched.

                - `type: "none"`

              - `BetaManagedAgentsWebFetchURLSourceOnly object`

                Only the named tools' results contribute URLs that may be fetched.

                - `type: "only"`

                - `tools: array of BetaManagedAgentsWebFetchURLSourceToolReference`

                  The tools whose results contribute. Between 1 and 128 entries, each with a unique name. An empty list is rejected; use `"none"` to exclude every tool's results.

                  - `type: "tool_reference"`

                    Must be "tool_reference".

                  - `name: string`

                    Name of the tool. Compared exactly, so the match is case-sensitive.

                    minLength: 1, maxLength: 128

              - `BetaManagedAgentsWebFetchURLSourceExcept object`

                Every tool's results contribute URLs that may be fetched, except the named tools' results.

                - `type: "except"`

                - `tools: array of BetaManagedAgentsWebFetchURLSourceToolReference`

                  The tools whose results do not contribute. Between 1 and 128 entries, each with a unique name. An empty list is rejected; use `"all"` to include every tool's results.

                  - `type: "tool_reference"`

                    Must be "tool_reference".

                  - `name: string`

                    Name of the tool. Compared exactly, so the match is case-sensitive.

                    minLength: 1, maxLength: 128

            - `server_tool_results: BetaManagedAgentsWebFetchURLSourceToolFilter or null`

              Which of the `web_search` and `web_fetch` tools' results contribute URLs that may be fetched. Null when not set, which allows both.

            - `user_input: BetaManagedAgentsWebFetchURLSourceUserInput or null`

              Whether URLs in the text of user messages may be fetched. Null when not set, which allows them.

              - `BetaManagedAgentsWebFetchURLSourceAll object`

                Every URL from this source may be fetched. This is the default.

              - `BetaManagedAgentsWebFetchURLSourceNone object`

                This source contributes no URLs that may be fetched.

          - `allowed_domains: optional array of string`

          - `blocked_domains: optional array of string`

          - `max_content_tokens: optional number or null`

            format: int32

        - `BetaManagedAgentsWebSearchToolConfig object`

          Configuration for the `web_search` tool.

          - `type: "web_search"`

          - `enabled: boolean`

          - `name: "web_search"`

          - `permission_policy: BetaManagedAgentsAlwaysAllowPolicy or BetaManagedAgentsAlwaysAskPolicy or BetaManagedAgentsAutoPolicy`

            Permission policy for tool execution.

            - `BetaManagedAgentsAlwaysAllowPolicy object`

              Tool calls are automatically approved without user confirmation.

            - `BetaManagedAgentsAlwaysAskPolicy object`

              Tool calls require user confirmation before execution.

            - `BetaManagedAgentsAutoPolicy object`

              The server decides each tool call individually. From the tool, its input, and the session content so far, it judges whether the call is safe to execute or high-risk: a safe call evaluates to allow, and a high-risk call evaluates to deny. A call the server cannot judge evaluates to ask, or to deny for some causes, such as when the organization is out of credits or has reached a spend limit.

          - `allowed_domains: optional array of string`

          - `blocked_domains: optional array of string`

          - `user_location: optional BetaManagedAgentsUserLocation or null`

            Approximate user location for search result localization.

            - `type: "approximate"`

              Location precision. Only "approximate" is supported.

            - `city: optional string or null`

              City name.

              minLength: 1, maxLength: 255

            - `country: optional string or null`

              Two-letter ISO 3166-1 country code, uppercase.

              pattern: ^[A-Z]{2}$

            - `region: optional string or null`

              Region or state name.

              minLength: 1, maxLength: 255

            - `timezone: optional string or null`

              IANA timezone identifier, e.g., `America/Los_Angeles`.

              minLength: 1, maxLength: 255

      - `default_config: BetaManagedAgentsAgentToolsetDefaultConfig`

        Resolved default configuration for agent tools.

        - `enabled: boolean`

        - `permission_policy: BetaManagedAgentsAlwaysAllowPolicy or BetaManagedAgentsAlwaysAskPolicy or BetaManagedAgentsAutoPolicy`

          Permission policy for tool execution.

          - `BetaManagedAgentsAlwaysAllowPolicy object`

            Tool calls are automatically approved without user confirmation.

          - `BetaManagedAgentsAlwaysAskPolicy object`

            Tool calls require user confirmation before execution.

          - `BetaManagedAgentsAutoPolicy object`

            The server decides each tool call individually. From the tool, its input, and the session content so far, it judges whether the call is safe to execute or high-risk: a safe call evaluates to allow, and a high-risk call evaluates to deny. A call the server cannot judge evaluates to ask, or to deny for some causes, such as when the organization is out of credits or has reached a spend limit.

    - `BetaManagedAgentsMCPToolset object`

      - `type: "mcp_toolset"`

      - `configs: array of BetaManagedAgentsMCPToolConfig`

        - `enabled: boolean`

        - `name: string`

        - `permission_policy: BetaManagedAgentsAlwaysAllowPolicy or BetaManagedAgentsAlwaysAskPolicy or BetaManagedAgentsAutoPolicy`

          Permission policy for tool execution.

          - `BetaManagedAgentsAlwaysAllowPolicy object`

            Tool calls are automatically approved without user confirmation.

          - `BetaManagedAgentsAlwaysAskPolicy object`

            Tool calls require user confirmation before execution.

          - `BetaManagedAgentsAutoPolicy object`

            The server decides each tool call individually. From the tool, its input, and the session content so far, it judges whether the call is safe to execute or high-risk: a safe call evaluates to allow, and a high-risk call evaluates to deny. A call the server cannot judge evaluates to ask, or to deny for some causes, such as when the organization is out of credits or has reached a spend limit.

      - `default_config: BetaManagedAgentsMCPToolsetDefaultConfig`

        Resolved default configuration for all tools from an MCP server.

        - `enabled: boolean`

        - `permission_policy: BetaManagedAgentsAlwaysAllowPolicy or BetaManagedAgentsAlwaysAskPolicy or BetaManagedAgentsAutoPolicy`

          Permission policy for tool execution.

          - `BetaManagedAgentsAlwaysAllowPolicy object`

            Tool calls are automatically approved without user confirmation.

          - `BetaManagedAgentsAlwaysAskPolicy object`

            Tool calls require user confirmation before execution.

          - `BetaManagedAgentsAutoPolicy object`

            The server decides each tool call individually. From the tool, its input, and the session content so far, it judges whether the call is safe to execute or high-risk: a safe call evaluates to allow, and a high-risk call evaluates to deny. A call the server cannot judge evaluates to ask, or to deny for some causes, such as when the organization is out of credits or has reached a spend limit.

      - `mcp_server_name: string`

    - `BetaManagedAgentsCustomTool object`

      A custom tool as returned in API responses.

      - `type: "custom"`

      - `description: string`

      - `input_schema: BetaManagedAgentsCustomToolInputSchema`

        JSON Schema for custom tool input parameters.

        - `type: "object"`

        - `properties: optional map[unknown] or null`

        - `required: optional array of string or null`

      - `name: string`

      - `permission_policy: optional BetaManagedAgentsAlwaysAllowPolicy or BetaManagedAgentsAlwaysAskPolicy or BetaManagedAgentsAutoPolicy`

        Permission policy for this tool. May be absent when none was set, in which case `always_allow` applies.

        - `BetaManagedAgentsAlwaysAllowPolicy object`

          Tool calls are automatically approved without user confirmation.

        - `BetaManagedAgentsAlwaysAskPolicy object`

          Tool calls require user confirmation before execution.

        - `BetaManagedAgentsAutoPolicy object`

          The server evaluates each tool call individually. From the tool, its input, and the session content so far, it judges whether the call is safe to execute or high-risk: safe calls are allowed and high-risk calls are denied. If the server cannot reach a judgment, the call evaluates to ask or, for some causes, to deny (for example, when the organization is out of credits or has reached a spend limit).

    - `BetaManagedAgentsMemoryToolset20261030 object`

      The memory toolset of an agent, with every default filled in.

      - `type: "memory_toolset_20261030"`

      - `configs: array of BetaManagedAgentsMemoryToolConfig`

        The entries sent in the request, in the order they were sent. Empty if the request sent none.

        - `type: BetaManagedAgentsMemoryToolName`

          The same value as `name`.

          - `"memory_list"`

          - `"memory_read"`

          - `"memory_search"`

          - `"memory_write"`

          - `"memory_str_replace"`

          - `"memory_append"`

          - `"memory_delete"`

        - `enabled: boolean`

        - `name: BetaManagedAgentsMemoryToolName`

          Memory tool identifier. `memory_list`, `memory_read`, and `memory_search` are read tools; `memory_write`, `memory_str_replace`, `memory_append`, and `memory_delete` are write tools.

        - `permission_policy: BetaManagedAgentsAlwaysAllowPolicy or BetaManagedAgentsAlwaysAskPolicy or BetaManagedAgentsAutoPolicy`

          Permission policy for tool execution.

          - `BetaManagedAgentsAlwaysAllowPolicy object`

            Tool calls are automatically approved without user confirmation.

          - `BetaManagedAgentsAlwaysAskPolicy object`

            Tool calls require user confirmation before execution.

          - `BetaManagedAgentsAutoPolicy object`

            The server evaluates each tool call individually. From the tool, its input, and the session content so far, it judges whether the call is safe to execute or high-risk: safe calls are allowed and high-risk calls are denied. If the server cannot reach a judgment, the call evaluates to ask or, for some causes, to deny (for example, when the organization is out of credits or has reached a spend limit).

      - `default_config: BetaManagedAgentsAgentToolsetDefaultConfig`

        Resolved default configuration for agent tools.

  - `updated_at: string`

    When this version was written.

    format: date-time

  - `version: number`

    The agent's current version. Starts at 1 and increments when an update changes the agent.

    format: int32

  - `execution_identity: optional BetaManagedAgentsBedrockExecutionIdentity or null`

    The IAM role that a session of this agent can assume when its create-session request names no role (see `execution_identity` on create session). It is an object of the form `{"type": "aws_role", "role_arn": "<role ARN>"}`. This field does not restrict the roles that the agent's sessions can use: a create-session request can name a different role. It is also not the execution role of the session's sandbox. The field is null only for an agent that was stored with no role, which no request can create.

    - `BetaManagedAgentsAWSRoleExecutionIdentity object`

      An AWS IAM role principal as returned in API responses.

      - `type: "aws_role"`

      - `role_arn: string`

        The IAM role's ARN.
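
The permission policies above can be summarized as a small decision table. The following is a minimal sketch of that logic, not the server's implementation. The function name `resolve_tool_call` and the judgment labels `safe`, `out_of_credits` and `spend_limit` are hypothetical and are not API values; `high_risk` matches the `reason_code` reported when `auto` denies a high-risk call.

```bash
# Hypothetical helper: prints the outcome (allow, ask, or deny) of one tool call.
# $1: policy type; empty models a custom tool with no policy, which means always_allow.
# $2: the server's judgment under "auto" (labels used by this sketch).
resolve_tool_call() {
  case "${1:-always_allow}" in
    always_allow) echo allow ;;
    always_ask)   echo ask ;;
    auto)
      case "${2:-}" in
        safe)      echo allow ;;
        high_risk) echo deny ;;
        # No judgment, for the two example causes that evaluate to deny.
        out_of_credits|spend_limit) echo deny ;;
        # No judgment evaluates to ask, except for causes that deny; the two above are only examples.
        *) echo ask ;;
      esac
      ;;
    *) echo "unknown policy: $1" >&2; return 1 ;;
  esac
}

resolve_tool_call auto high_risk  # prints: deny
```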

### Example

```bash
curl "https://bedrock.$AWS_REGION.amazonaws.com/anthropic/v1/agents" \
    -H 'Content-Type: application/json' \
    -H 'anthropic-version: 2026-10-21' \
    -H 'anthropic-beta: managed-agents-2026-04-01' \
    --aws-sigv4 "aws:amz:$AWS_REGION:bedrock" \
    --user "$AWS_ACCESS_KEY_ID:$AWS_SECRET_ACCESS_KEY" \
    -H "x-amz-security-token: $AWS_SESSION_TOKEN" \
    -d '{
          "execution_identity": {
            "role_arn": "arn:aws:iam::111122223333:role/ExampleAgentRole",
            "type": "aws_role"
          },
          "model": "us.anthropic.claude-sonnet-5-5",
          "name": "My First Agent",
          "description": "A general-purpose starter agent.",
          "metadata": {
            "foo": "bar"
          },
          "skills": [
            {
              "path": "/workspace/skills",
              "type": "sandbox_path"
            }
          ],
          "system": "You are a general-purpose agent that can research, write code, run commands, and use connected tools to complete the user'\''s task end to end.",
          "tools": [
            {
              "type": "agent_toolset_20260401"
            }
          ]
        }'
```
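
A minimal sketch of the same request with a custom tool, assuming the request accepts the same custom tool fields that the response returns (`type`, `name`, `description`, `input_schema`, `permission_policy`). The function name, the agent name, and the `lookup_order` tool are hypothetical.

```bash
# Hypothetical wrapper: creates an agent with one custom tool.
# Assumption: the request shape of a custom tool mirrors its response shape.
# The lookup_order tool and its order_id parameter are hypothetical.
create_order_agent() {
  curl "https://bedrock.$AWS_REGION.amazonaws.com/anthropic/v1/agents" \
      -H 'Content-Type: application/json' \
      -H 'anthropic-version: 2026-10-21' \
      -H 'anthropic-beta: managed-agents-2026-04-01' \
      --aws-sigv4 "aws:amz:$AWS_REGION:bedrock" \
      --user "$AWS_ACCESS_KEY_ID:$AWS_SECRET_ACCESS_KEY" \
      -H "x-amz-security-token: $AWS_SESSION_TOKEN" \
      -d '{
            "execution_identity": {
              "role_arn": "arn:aws:iam::111122223333:role/ExampleAgentRole",
              "type": "aws_role"
            },
            "model": "us.anthropic.claude-sonnet-5-5",
            "name": "Order Agent",
            "tools": [
              {
                "type": "custom",
                "name": "lookup_order",
                "description": "Look up an order by its ID.",
                "input_schema": {
                  "type": "object",
                  "properties": { "order_id": { "type": "string" } },
                  "required": ["order_id"]
                },
                "permission_policy": { "type": "always_ask" }
              }
            ]
          }'
}
```

The policy is set explicitly because a custom tool with no `permission_policy` is treated as `always_allow`.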

#### Response (200)

```json
{
  "id": "agent_011CZkYpogX7uDKUyvBTophP",
  "archived_at": null,
  "created_at": "2026-03-15T10:00:00Z",
  "created_by": {
    "arn": "arn:aws:iam::111122223333:role/ExampleRole",
    "role_id": "AROAEXAMPLEID",
    "type": "role_actor"
  },
  "description": "A general-purpose starter agent.",
  "mcp_servers": [
    {
      "gateway_arn": "arn:aws:bedrock-agentcore:us-east-1:111122223333:gateway/example-gateway-a1b2c3d4e5",
      "name": "example-mcp",
      "type": "aws_agentcore_gateway"
    }
  ],
  "metadata": {
    "foo": "bar"
  },
  "model": {
    "id": "us.anthropic.claude-sonnet-5-5",
    "effort": {
      "type": "low"
    },
    "inference_geo": "inference_geo",
    "speed": "standard"
  },
  "multiagent": null,
  "name": "My First Agent",
  "resource_arn": null,
  "skills": [
    {
      "path": "/workspace/skills",
      "type": "sandbox_path"
    }
  ],
  "system": "You are a general-purpose agent that can research, write code, run commands, and use connected tools to complete the user's task end to end.",
  "tools": [
    {
      "configs": [],
      "default_config": {
        "enabled": true,
        "permission_policy": {
          "type": "always_ask"
        }
      },
      "type": "agent_toolset_20260401"
    },
    {
      "configs": [],
      "default_config": {
        "enabled": true,
        "permission_policy": {
          "type": "always_ask"
        }
      },
      "mcp_server_name": "example-mcp",
      "type": "mcp_toolset"
    }
  ],
  "type": "agent",
  "updated_at": "2026-03-15T10:00:00Z",
  "version": 1,
  "execution_identity": {
    "role_arn": "arn:aws:iam::111122223333:role/ExampleAgentRole",
    "type": "aws_role"
  }
}
```

## List Agents

**GET** `/anthropic/v1/agents`

List Agents

### Query parameters

- `"created_at[gte]": optional string`

  Return agents created at or after this time (inclusive).

  format: date-time

- `"created_at[lte]": optional string`

  Return agents created at or before this time (inclusive).

  format: date-time

- `include_archived: optional boolean`

  Include archived agents in results. Defaults to false.

- `limit: optional number`

  Maximum results per page. Default 20, maximum 100.

  format: int32, maximum: 100

- `page: optional string`

  Opaque pagination cursor, taken from the `next_page` field of a previous response.
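
A minimal sketch of combining these filters, using a hypothetical `list_agents_since` wrapper. It assumes the server accepts the percent-encoded parameter name `created_at%5Bgte%5D` for `created_at[gte]`.

```bash
# Hypothetical wrapper: lists agents, archived ones included, created at or after $1.
# -G moves the --data-urlencode pairs into the query string of a GET request.
# --data-urlencode encodes only the value, so the brackets in the name are
# encoded by hand (assumption: the server decodes %5B and %5D to [ and ]).
list_agents_since() {
  curl -G "https://bedrock.$AWS_REGION.amazonaws.com/anthropic/v1/agents" \
      --data-urlencode "created_at%5Bgte%5D=$1" \
      --data-urlencode 'include_archived=true' \
      --data-urlencode 'limit=100' \
      -H 'anthropic-version: 2026-10-21' \
      -H 'anthropic-beta: managed-agents-2026-04-01' \
      --aws-sigv4 "aws:amz:$AWS_REGION:bedrock" \
      --user "$AWS_ACCESS_KEY_ID:$AWS_SECRET_ACCESS_KEY" \
      -H "x-amz-security-token: $AWS_SESSION_TOKEN"
}

# Usage: list_agents_since 2026-03-01T00:00:00Z
```

Encoding the value matters for timestamps with an offset such as `+02:00`, where a bare `+` could be read as a space.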

### Headers

- `"anthropic-version": optional string`

  The version of the Claude API you want to use.

  Read more about versioning and our version history [here](https://platform.claude.com/docs/en/api/versioning?sdk=http).

- `"anthropic-beta": optional array of AnthropicBeta`

  This endpoint is in beta: requests must send `managed-agents-2026-04-01` in this header.

  - `string`

  - `"computer-use-2024-10-22"`

  - `"computer-use-2025-01-24"`

  - `"output-128k-2025-02-19"`

  - `"mcp-client-2025-04-04"`

  - `"mcp-client-2025-11-20"`

  - `"dev-full-thinking-2025-05-14"`

  - `"interleaved-thinking-2025-05-14"`

  - `"code-execution-2025-05-22"`

  - `"context-1m-2025-08-07"`

  - `"context-management-2025-06-27"`

  - `"model-context-window-exceeded-2025-08-26"`

  - `"fast-mode-2026-02-01"`

  - `"output-300k-2026-03-24"`

  - `"user-profiles-2026-03-24"`

  - `"user-profiles-2026-08-18"`

  - `"user-profiles-2026-09-04"`

  - `"advisor-tool-2026-03-01"`

  - `"managed-agents-2026-04-01"`

  - `"dreaming-2026-04-21"`

  - `"thinking-token-count-2026-05-13"`

  - `"server-side-fallback-2026-06-01"`

  - `"server-side-fallback-2026-07-01"`

  - `"fallback-credit-2026-06-01"`

  - `"fallback-credit-2026-07-01"`

  - `"agent-memory-2026-07-22"`

  - `"mid-conversation-tool-changes-2026-07-01"`

  - `"compact-2026-01-12"`

  - `"computer-use-2025-11-24"`

  - `"mcp-tunnels-2026-06-22"`

  - `"structured-outputs-2025-11-13"`

  - `"task-budgets-2026-03-13"`

  - `"thinking-display-updates-2026-08-18"`

  - `"mid-conversation-output-config-2026-07-01"`

  - `"thinking-binding-controls-2026-08-01"`

  - `"mid-conversation-system-clear-at-2026-08-21"`

  - `"compact-2026-09-04"`

  - `"inline-tools-2026-09-15"`

  - `"mcp-client-2026-09-15"`

  - `"ce-plugins-2026-09-01"`

  - `"spend-limit-reads-2026-09-26"`

  - `"telemetry-destinations-2026-08-11"`

  - `"webhooks-2026-10-07"`

  - `"admin-user-sign-out-2026-10-08"`

  - `"message-threads-2026-08-12"`

  - `"analytics-usage-cost-2026-08-24"`

  - `"experimental-claude-tag-2026-10-21"`

  - `"admin-ip-allowlist-2026-10-22"`

  - `"ce-claude-code-managed-settings-2026-10-06"`

  - `"ce-connectors-2026-09-16"`

  - `"ce-project-tags-2026-10-09"`

  - `"efs-2026-10-01"`

  - `"google-managed-data-controls-2026-09-01"`

  - `"mcp-client-2026-11-21"`

  - `"platform-efs-attestation-2026-11-05"`

  - `"resumption-2026-10-08"`

  - `"thinking-display-titles-2026-12-01"`

  - `"user-profiles-billing-2026-10-01"`

### Returns

- `data: array of BetaManagedAgentsBedrockAgentListItem`

  List of agents.

  - `type: "agent"`

  - `id: string`

    Unique identifier of the agent.

    pattern: ^agent_(local_)?01[1-9A-HJ-NP-Za-km-z]{22}$

  - `archived_at: string or null`

    When the agent was archived. Null if not archived.

    format: date-time

  - `created_at: string`

    When version 1 was created. The same on every version.

    format: date-time

  - `model: BetaManagedAgentsBedrockAgentListItemModel`

    Model the agent uses. A list returns only the model's `id`.

    - `id: BetaManagedAgentsModel`

      The model that will power your agent.

      See [models](https://docs.anthropic.com/en/docs/models-overview) for additional details and options.

      - `"claude-opus-5-6"`

        Powerful intelligence for coding, knowledge work, and long-running agents

      - `"claude-sonnet-5-6"`

        Efficient model for coding and agents

      - `"claude-fable-5-2"`

        Built for the most ambitious work in coding, enterprise workflows, and the sciences

      - `"claude-haiku-5-5"`

        Fastest model for high-volume, real-time tasks

      - `"claude-sonnet-5-5"`

        Efficient model for coding and agents

      - `"claude-opus-5-5"`

        Powerful intelligence for coding, knowledge work, and long-running agents

      - `"claude-fable-5-1"`

        Frontier intelligence for ambitious tasks across coding, scientific discovery, and enterprise workflows

      - `"claude-sonnet-5"`

        Efficient model for coding and agents

      - `"claude-fable-5"`

        Next generation of intelligence for the hardest knowledge work and coding problems

      - `"claude-opus-5"`

        Powerful intelligence for long-running agents and coding

      - `"claude-opus-4-8"`

        Powerful intelligence for long-running agents and coding

      - `"claude-opus-4-7"`

        Powerful intelligence for long-running agents and coding

      - `"claude-opus-4-6"`

        Powerful intelligence for long-running agents and coding

      - `"claude-sonnet-4-6"`

        Best combination of speed and intelligence

      - `"claude-haiku-4-5"`

      - `"claude-haiku-4-5-20251001"`

      - `"claude-opus-4-5"`

        **Deprecated**: Will reach end-of-life on January 22, 2027. Please migrate to claude-opus-5-5. Visit https://docs.anthropic.com/en/docs/resources/model-deprecations for more information.

        Powerful intelligence for long-running agents and coding

      - `"claude-opus-4-5-20251101"`

        **Deprecated**: Will reach end-of-life on January 22, 2027. Please migrate to claude-opus-5-5. Visit https://docs.anthropic.com/en/docs/resources/model-deprecations for more information.

        Powerful intelligence for long-running agents and coding

      - `string`

  - `name: string`

    Human-readable name of the agent.

  - `resource_arn: string or null`

    ARN of the agent itself, not of an IAM role. It never changes. Null for an agent that was created without one.

    maxLength: 512

  - `updated_at: string`

    When this version was written.

    format: date-time

  - `version: number`

    The agent version that this item describes. When listing agents, this is the agent's current version; when listing an agent's versions, each item shows a different version. Starts at 1 and increments when an update changes the agent.

    format: int32

- `next_page: optional string or null`

  Opaque cursor for the next page. Null or omitted when there are no more results.

  pattern: ^page_[A-Za-z0-9_-]+$

### Example

```bash
curl "https://bedrock.$AWS_REGION.amazonaws.com/anthropic/v1/agents" \
    -H 'anthropic-version: 2026-10-21' \
    -H 'anthropic-beta: managed-agents-2026-04-01' \
    --aws-sigv4 "aws:amz:$AWS_REGION:bedrock" \
    --user "$AWS_ACCESS_KEY_ID:$AWS_SECRET_ACCESS_KEY" \
    -H "x-amz-security-token: $AWS_SESSION_TOKEN"
```

#### Response (200)

```json
{
  "data": [
    {
      "id": "agent_011CZkYpogX7uDKUyvBTophP",
      "archived_at": null,
      "created_at": "2026-03-15T10:00:00Z",
      "model": {
        "id": "us.anthropic.claude-sonnet-5-5"
      },
      "name": "My First Agent",
      "resource_arn": null,
      "type": "agent",
      "updated_at": "2026-03-15T10:00:00Z",
      "version": 1
    }
  ],
  "next_page": "page_N"
}
```
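
To read every page, send each response's `next_page` back as `page` until it is null or omitted. The following is a minimal sketch with a hypothetical `list_all_agents` function. It extracts the cursor with `sed` and the documented cursor pattern, assuming the key and its value appear on the same line; a JSON parser is more robust.

```bash
# Hypothetical helper: prints every page of the agent list, one response after another.
list_all_agents() {
  page=""
  while :; do
    url="https://bedrock.$AWS_REGION.amazonaws.com/anthropic/v1/agents?limit=100"
    # The cursor pattern allows only URL-safe characters, so no encoding is needed.
    if [ -n "$page" ]; then url="$url&page=$page"; fi

    body=$(curl --fail --silent --show-error "$url" \
        -H 'anthropic-version: 2026-10-21' \
        -H 'anthropic-beta: managed-agents-2026-04-01' \
        --aws-sigv4 "aws:amz:$AWS_REGION:bedrock" \
        --user "$AWS_ACCESS_KEY_ID:$AWS_SECRET_ACCESS_KEY" \
        -H "x-amz-security-token: $AWS_SESSION_TOKEN") || return 1
    printf '%s\n' "$body"

    # Assumption: "next_page" and its value are on one line.
    # The result is empty when next_page is null or omitted, which ends the loop.
    page=$(printf '%s\n' "$body" |
      sed -n 's/.*"next_page"[[:space:]]*:[[:space:]]*"\(page_[A-Za-z0-9_-]*\)".*/\1/p')
    [ -n "$page" ] || break
  done
}
```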

## Get Agent

**GET** `/anthropic/v1/agents/{agent_id}`

Get Agent

### Path parameters

- `agent_id: string`

  Unique identifier of the agent to retrieve.
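
A minimal sketch of checking an ID before placing it in the path, assuming `agent_id` follows the same pattern documented for the `id` field of an agent. The function name `is_agent_id` is hypothetical.

```bash
# Hypothetical helper: succeeds when $1 matches the documented pattern of an agent's id.
# Assumption: the agent_id path parameter uses that same pattern.
# LC_ALL=C keeps the character ranges in plain ASCII order.
is_agent_id() {
  printf '%s\n' "$1" |
    LC_ALL=C grep -Eq '^agent_(local_)?01[1-9A-HJ-NP-Za-km-z]{22}$'
}

is_agent_id agent_011CZkYpogX7uDKUyvBTophP && echo valid  # prints: valid
```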

### Query parameters

- `version: optional number`

  Agent version. Omit for the most recent version. Must be at least 1 if specified.

  format: int32
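
A minimal sketch of fetching either the most recent version or a specific one, using a hypothetical `get_agent` wrapper. The client-side check mirrors the rule that `version` must be at least 1.

```bash
# Hypothetical wrapper. $1: agent ID. $2: optional version (omit for the most recent).
get_agent() {
  url="https://bedrock.$AWS_REGION.amazonaws.com/anthropic/v1/agents/$1"
  if [ -n "${2:-}" ]; then
    # Reject non-integers and values below 1 before sending the request.
    if ! [ "$2" -ge 1 ] 2>/dev/null; then
      echo "version must be an integer of at least 1" >&2
      return 1
    fi
    url="$url?version=$2"
  fi
  curl "$url" \
      -H 'anthropic-version: 2026-10-21' \
      -H 'anthropic-beta: managed-agents-2026-04-01' \
      --aws-sigv4 "aws:amz:$AWS_REGION:bedrock" \
      --user "$AWS_ACCESS_KEY_ID:$AWS_SECRET_ACCESS_KEY" \
      -H "x-amz-security-token: $AWS_SESSION_TOKEN"
}

# Usage: get_agent agent_011CZkYpogX7uDKUyvBTophP 1
```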

### Headers

- `"anthropic-version": optional string`

  The version of the Claude API you want to use.

  Read more about versioning and our version history [here](https://platform.claude.com/docs/en/api/versioning?sdk=http).

- `"anthropic-beta": optional array of AnthropicBeta`

  This endpoint is in beta: requests must send `managed-agents-2026-04-01` in this header.

  - `string`

  - `"computer-use-2024-10-22"`

  - `"computer-use-2025-01-24"`

  - `"output-128k-2025-02-19"`

  - `"mcp-client-2025-04-04"`

  - `"mcp-client-2025-11-20"`

  - `"dev-full-thinking-2025-05-14"`

  - `"interleaved-thinking-2025-05-14"`

  - `"code-execution-2025-05-22"`

  - `"context-1m-2025-08-07"`

  - `"context-management-2025-06-27"`

  - `"model-context-window-exceeded-2025-08-26"`

  - `"fast-mode-2026-02-01"`

  - `"output-300k-2026-03-24"`

  - `"user-profiles-2026-03-24"`

  - `"user-profiles-2026-08-18"`

  - `"user-profiles-2026-09-04"`

  - `"advisor-tool-2026-03-01"`

  - `"managed-agents-2026-04-01"`

  - `"dreaming-2026-04-21"`

  - `"thinking-token-count-2026-05-13"`

  - `"server-side-fallback-2026-06-01"`

  - `"server-side-fallback-2026-07-01"`

  - `"fallback-credit-2026-06-01"`

  - `"fallback-credit-2026-07-01"`

  - `"agent-memory-2026-07-22"`

  - `"mid-conversation-tool-changes-2026-07-01"`

  - `"compact-2026-01-12"`

  - `"computer-use-2025-11-24"`

  - `"mcp-tunnels-2026-06-22"`

  - `"structured-outputs-2025-11-13"`

  - `"task-budgets-2026-03-13"`

  - `"thinking-display-updates-2026-08-18"`

  - `"mid-conversation-output-config-2026-07-01"`

  - `"thinking-binding-controls-2026-08-01"`

  - `"mid-conversation-system-clear-at-2026-08-21"`

  - `"compact-2026-09-04"`

  - `"inline-tools-2026-09-15"`

  - `"mcp-client-2026-09-15"`

  - `"ce-plugins-2026-09-01"`

  - `"spend-limit-reads-2026-09-26"`

  - `"telemetry-destinations-2026-08-11"`

  - `"webhooks-2026-10-07"`

  - `"admin-user-sign-out-2026-10-08"`

  - `"message-threads-2026-08-12"`

  - `"analytics-usage-cost-2026-08-24"`

  - `"experimental-claude-tag-2026-10-21"`

  - `"admin-ip-allowlist-2026-10-22"`

  - `"ce-claude-code-managed-settings-2026-10-06"`

  - `"ce-connectors-2026-09-16"`

  - `"ce-project-tags-2026-10-09"`

  - `"efs-2026-10-01"`

  - `"google-managed-data-controls-2026-09-01"`

  - `"mcp-client-2026-11-21"`

  - `"platform-efs-attestation-2026-11-05"`

  - `"resumption-2026-10-08"`

  - `"thinking-display-titles-2026-12-01"`

  - `"user-profiles-billing-2026-10-01"`

### Returns

- `BetaManagedAgentsBedrockAgent object`

  A Managed Agents `agent` on Amazon Bedrock.

  - `type: "agent"`

  - `id: string`

    Unique identifier of the agent.

    pattern: ^agent_(local_)?01[1-9A-HJ-NP-Za-km-z]{22}$

  - `archived_at: string or null`

    When the agent was archived. Null if not archived.

    format: date-time

  - `created_at: string`

    When version 1 was created. The same on every version.

    format: date-time

  - `created_by: BetaManagedAgentsCallerIdentity or null`

    The caller that created the agent. The same on every version. Null when no creator was recorded.

    - `BetaManagedAgentsPersonActor object`

      A person who signed in through an identity provider.

      - `type: "person_actor"`

      - `issuer: string`

        The person's identity provider.

        maxLength: 512

      - `subject: string`

        The person's subject at that identity provider.

        maxLength: 1024

    - `BetaManagedAgentsRoleActor object`

      An IAM role.

      - `type: "role_actor"`

      - `arn: string`

        The IAM role's ARN.

        maxLength: 768

      - `role_id: string`

        The IAM role's unique ID.

        maxLength: 128

    - `BetaManagedAgentsIAMUserActor object`

      An IAM user.

      - `type: "iam_user_actor"`

      - `arn: string`

        The IAM user's ARN at the time of the request. Renaming the user changes its ARN but not its ID.

        maxLength: 768

      - `iam_user_id: string`

        The IAM user's unique ID.

        maxLength: 128

    - `BetaManagedAgentsRootUserActor object`

      The root user of an AWS account.

      - `type: "root_user_actor"`

      - `arn: string`

        The root user's ARN.

        maxLength: 768

  - `description: string or null`

    Description of what the agent does. Null until set.

  - `mcp_servers: array of BetaManagedAgentsGatewayMCPServer`

    MCP servers the agent connects to.

    - `BetaManagedAgentsAWSAgentCoreGatewayMCPServer object`

      MCP server connection through an Amazon Bedrock AgentCore gateway as returned in API responses.

      - `type: "aws_agentcore_gateway"`

      - `gateway_arn: string`

        ARN of the gateway.

      - `name: string`

        Unique name of this server, referenced by `mcp_toolset` configurations.

  - `metadata: map[string]`

    Arbitrary key-value metadata.

  - `model: BetaManagedAgentsModelConfig`

    Model the agent uses.

    - `id: BetaManagedAgentsModel`

      The model that will power your agent.

      See [models](https://docs.anthropic.com/en/docs/models-overview) for additional details and options.

      - `"claude-opus-5-6"`

        Powerful intelligence for coding, knowledge work, and long-running agents

      - `"claude-sonnet-5-6"`

        Efficient model for coding and agents

      - `"claude-fable-5-2"`

        Built for the most ambitious work in coding, enterprise workflows, and the sciences

      - `"claude-haiku-5-5"`

        Fastest model for high-volume, real-time tasks

      - `"claude-sonnet-5-5"`

        Efficient model for coding and agents

      - `"claude-opus-5-5"`

        Powerful intelligence for coding, knowledge work, and long-running agents

      - `"claude-fable-5-1"`

        Frontier intelligence for ambitious tasks across coding, scientific discovery, and enterprise workflows

      - `"claude-sonnet-5"`

        Efficient model for coding and agents

      - `"claude-fable-5"`

        Next generation of intelligence for the hardest knowledge work and coding problems

      - `"claude-opus-5"`

        Powerful intelligence for long-running agents and coding

      - `"claude-opus-4-8"`

        Powerful intelligence for long-running agents and coding

      - `"claude-opus-4-7"`

        Powerful intelligence for long-running agents and coding

      - `"claude-opus-4-6"`

        Powerful intelligence for long-running agents and coding

      - `"claude-sonnet-4-6"`

        Best combination of speed and intelligence

      - `"claude-haiku-4-5"`

      - `"claude-haiku-4-5-20251001"`

      - `"claude-opus-4-5"`

        **Deprecated**: Will reach end-of-life on January 22, 2027. Please migrate to claude-opus-5-5. Visit https://docs.anthropic.com/en/docs/resources/model-deprecations for more information.

        Powerful intelligence for long-running agents and coding

      - `"claude-opus-4-5-20251101"`

        **Deprecated**: Will reach end-of-life on January 22, 2027. Please migrate to claude-opus-5-5. Visit https://docs.anthropic.com/en/docs/resources/model-deprecations for more information.

        Powerful intelligence for long-running agents and coding

      - `string`

    - `effort: optional BetaManagedAgentsEffortLow or BetaManagedAgentsEffortMedium or BetaManagedAgentsEffortHigh or 2 more`

      How hard Claude works on each inference call. One of `low`, `medium`, `high`, `xhigh`, `max`. Always present; resolved to the per-model default at save time when not supplied.

      - `BetaManagedAgentsEffortLow object`

        Low effort. Favors latency over reasoning depth.

        - `type: "low"`

      - `BetaManagedAgentsEffortMedium object`

        Medium effort. Balances latency and reasoning depth.

        - `type: "medium"`

      - `BetaManagedAgentsEffortHigh object`

        High effort. Favors reasoning depth.

        - `type: "high"`

      - `BetaManagedAgentsEffortXHigh object`

        Extra-high effort. Not all models accept this level.

        - `type: "xhigh"`

      - `BetaManagedAgentsEffortMax object`

        Maximum effort. Favors reasoning depth over latency.

        - `type: "max"`

    - `inference_geo: optional string`

      Geographic region for model inference. When unset, requests fall back to the workspace's `default_inference_geo`.

    - `speed: optional "standard" or "fast"`

      Inference speed mode. `fast` provides significantly faster output token generation at premium pricing. Defaults to `standard`. Not all models support `fast`; invalid combinations are rejected at create time.

      - `"standard"`

      - `"fast"`

  - `multiagent: BetaManagedAgentsBedrockMultiagent or null`

    Multiagent orchestration configuration. Null when the agent is single-threaded.

    - `BetaManagedAgentsBedrockMultiagentCoordinator object`

      Resolved coordinator topology with a concrete agent roster.

      - `type: "coordinator"`

      - `agents: array of BetaManagedAgentsBedrockMultiagentRosterEntry`

        Agents the coordinator may spawn as session threads, each resolved to a specific version.

        - `BetaManagedAgentsAgentReference object`

          A resolved agent reference with a concrete version.

          - `type: "agent"`

          - `id: string`

          - `version: number`

            format: int32

  - `name: string`

    Human-readable name of the agent.

  - `resource_arn: string or null`

    ARN of the agent itself, not of an IAM role. It never changes. Null for an agent that was created without one.

    maxLength: 512

  - `skills: array of BetaManagedAgentsSandboxSkill`

    Folders of skills available to the agent.

    - `BetaManagedAgentsSandboxPathSkill object`

      A folder in the session's sandbox that contains skills, as returned in API responses.

      - `type: "sandbox_path"`

      - `path: string`

        Absolute path of the folder.

    - `BetaManagedAgentsS3MountSkill object`

      An S3 folder that contains skills, as returned in API responses.

      - `type: "s3_mount"`

      - `mount_path: string`

        Where the folder is mounted in the sandbox.

      - `region: string`

        AWS Region of the bucket.

      - `s3_uri: string`

        The S3 folder, with exactly one trailing `/`. `{session_id}` is returned as written.

  - `system: string or null`

    System prompt. Null until set.

  - `tools: array of BetaManagedAgentsBedrockAgentTool`

    Tool configurations available to the agent, with every default filled in.

    - `BetaManagedAgentsAgentToolset20260401 object`

      - `type: "agent_toolset_20260401"`

      - `configs: array of BetaManagedAgentsAgentToolConfig`

        - `BetaManagedAgentsBashToolConfig object`

          Configuration for the bash tool.

          - `type: "bash"`

          - `enabled: boolean`

          - `name: "bash"`

          - `permission_policy: BetaManagedAgentsAlwaysAllowPolicy or BetaManagedAgentsAlwaysAskPolicy or BetaManagedAgentsAutoPolicy`

            Permission policy for tool execution.

            - `BetaManagedAgentsAlwaysAllowPolicy object`

              Tool calls are automatically approved without user confirmation.

              - `type: "always_allow"`

            - `BetaManagedAgentsAlwaysAskPolicy object`

              Tool calls require user confirmation before execution.

              - `type: "always_ask"`

            - `BetaManagedAgentsAutoPolicy object`

              The server evaluates each tool call individually. From the tool, its input, and the session content so far, it judges whether the call is safe to execute or high-risk: safe calls are allowed and high-risk calls are denied. If the server cannot reach a judgment, the call evaluates to ask or, for some causes, to deny (for example, when the organization is out of credits or has reached a spend limit).

              - `type: "auto"`

        - `BetaManagedAgentsEditToolConfig object`

          Configuration for the edit tool.

          - `type: "edit"`

          - `enabled: boolean`

          - `name: "edit"`

          - `permission_policy: BetaManagedAgentsAlwaysAllowPolicy or BetaManagedAgentsAlwaysAskPolicy or BetaManagedAgentsAutoPolicy`

            Permission policy for tool execution.

            - `BetaManagedAgentsAlwaysAllowPolicy object`

              Tool calls are automatically approved without user confirmation.

            - `BetaManagedAgentsAlwaysAskPolicy object`

              Tool calls require user confirmation before execution.

            - `BetaManagedAgentsAutoPolicy object`

              The server evaluates each tool call individually. From the tool, its input, and the session content so far, it judges whether the call is safe to execute or high-risk: safe calls are allowed and high-risk calls are denied. If the server cannot reach a judgment, the call evaluates to ask or, for some causes, to deny (for example, when the organization is out of credits or has reached a spend limit).

        - `BetaManagedAgentsReadToolConfig object`

          Configuration for the read tool.

          - `type: "read"`

          - `enabled: boolean`

          - `name: "read"`

          - `permission_policy: BetaManagedAgentsAlwaysAllowPolicy or BetaManagedAgentsAlwaysAskPolicy or BetaManagedAgentsAutoPolicy`

            Permission policy for tool execution.

            - `BetaManagedAgentsAlwaysAllowPolicy object`

              Tool calls are automatically approved without user confirmation.

            - `BetaManagedAgentsAlwaysAskPolicy object`

              Tool calls require user confirmation before execution.

            - `BetaManagedAgentsAutoPolicy object`

              The server evaluates each tool call individually. From the tool, its input, and the session content so far, it judges whether the call is safe to execute or high-risk: safe calls are allowed and high-risk calls are denied. If the server cannot reach a judgment, the call evaluates to ask or, for some causes, to deny (for example, when the organization is out of credits or has reached a spend limit).

        - `BetaManagedAgentsWriteToolConfig object`

          Configuration for the write tool.

          - `type: "write"`

          - `enabled: boolean`

          - `name: "write"`

          - `permission_policy: BetaManagedAgentsAlwaysAllowPolicy or BetaManagedAgentsAlwaysAskPolicy or BetaManagedAgentsAutoPolicy`

            Permission policy for tool execution.

            - `BetaManagedAgentsAlwaysAllowPolicy object`

              Tool calls are automatically approved without user confirmation.

            - `BetaManagedAgentsAlwaysAskPolicy object`

              Tool calls require user confirmation before execution.

            - `BetaManagedAgentsAutoPolicy object`

              The server evaluates each tool call individually. From the tool, its input, and the session content so far, it judges whether the call is safe to execute or high-risk: safe calls are allowed and high-risk calls are denied. If the server cannot reach a judgment, the call evaluates to ask or, for some causes, to deny (for example, when the organization is out of credits or has reached a spend limit).

        - `BetaManagedAgentsGlobToolConfig object`

          Configuration for the glob tool.

          - `type: "glob"`

          - `enabled: boolean`

          - `name: "glob"`

          - `permission_policy: BetaManagedAgentsAlwaysAllowPolicy or BetaManagedAgentsAlwaysAskPolicy or BetaManagedAgentsAutoPolicy`

            Permission policy for tool execution.

            - `BetaManagedAgentsAlwaysAllowPolicy object`

              Tool calls are automatically approved without user confirmation.

            - `BetaManagedAgentsAlwaysAskPolicy object`

              Tool calls require user confirmation before execution.

            - `BetaManagedAgentsAutoPolicy object`

              The server evaluates each tool call individually. From the tool, its input, and the session content so far, it judges whether the call is safe to execute or high-risk: safe calls are allowed and high-risk calls are denied. If the server cannot reach a judgment, the call evaluates to ask or, for some causes, to deny (for example, when the organization is out of credits or has reached a spend limit).

        - `BetaManagedAgentsGrepToolConfig object`

          Configuration for the grep tool.

          - `type: "grep"`

          - `enabled: boolean`

          - `name: "grep"`

          - `permission_policy: BetaManagedAgentsAlwaysAllowPolicy or BetaManagedAgentsAlwaysAskPolicy or BetaManagedAgentsAutoPolicy`

            Permission policy for tool execution.

            - `BetaManagedAgentsAlwaysAllowPolicy object`

              Tool calls are automatically approved without user confirmation.

            - `BetaManagedAgentsAlwaysAskPolicy object`

              Tool calls require user confirmation before execution.

            - `BetaManagedAgentsAutoPolicy object`

              The server decides each tool call individually. Based on the tool, its input, and the session content so far, it judges whether the call is safe to execute or high-risk: a safe call evaluates to allow, and a high-risk call evaluates to deny. If the server cannot reach a judgment, the call evaluates to ask or, for some causes, to deny (for example, when the organization is out of credits or has reached a spend limit).

        - `BetaManagedAgentsWebFetchToolConfig object`

          Configuration for the web_fetch tool.

          - `type: "web_fetch"`

          - `enabled: boolean`

          - `name: "web_fetch"`

          - `permission_policy: BetaManagedAgentsAlwaysAllowPolicy or BetaManagedAgentsAlwaysAskPolicy or BetaManagedAgentsAutoPolicy`

            Permission policy for tool execution.

            - `BetaManagedAgentsAlwaysAllowPolicy object`

              Tool calls are automatically approved without user confirmation.

            - `BetaManagedAgentsAlwaysAskPolicy object`

              Tool calls require user confirmation before execution.

            - `BetaManagedAgentsAutoPolicy object`

              The server decides each tool call individually. Based on the tool, its input, and the session content so far, it judges whether the call is safe to execute or high-risk: a safe call evaluates to allow, and a high-risk call evaluates to deny. If the server cannot reach a judgment, the call evaluates to ask or, for some causes, to deny (for example, when the organization is out of credits or has reached a spend limit).

          - `url_sources: BetaManagedAgentsWebFetchURLSources or null`

            Which sources contribute URLs the tool may fetch. Always returned in object form. Null when not set, which allows every source.

            - `client_tool_results: BetaManagedAgentsWebFetchURLSourceToolFilter or null`

              Which custom tools' results contribute URLs that may be fetched. Null when not set, which allows every custom tool's results.

              - `BetaManagedAgentsWebFetchURLSourceAll object`

                Every URL from this source may be fetched. This is the default.

                - `type: "all"`

              - `BetaManagedAgentsWebFetchURLSourceNone object`

                This source contributes no URLs that may be fetched.

                - `type: "none"`

              - `BetaManagedAgentsWebFetchURLSourceOnly object`

                Only the named tools' results contribute URLs that may be fetched.

                - `type: "only"`

                - `tools: array of BetaManagedAgentsWebFetchURLSourceToolReference`

                  The tools whose results contribute. Between 1 and 128 entries, each with a different name. An empty list is rejected; use "none" to allow no tool's results.

                  - `type: "tool_reference"`

                    Must be "tool_reference".

                  - `name: string`

                    Name of the tool. Matched exactly, including letter case.

                    minLength: 1, maxLength: 128

              - `BetaManagedAgentsWebFetchURLSourceExcept object`

                Every tool's results contribute URLs that may be fetched, except the named tools' results.

                - `type: "except"`

                - `tools: array of BetaManagedAgentsWebFetchURLSourceToolReference`

                  The tools whose results do not contribute. Between 1 and 128 entries, each with a different name. An empty list is rejected; use "all" to allow every tool's results.

                  - `type: "tool_reference"`

                    Must be "tool_reference".

                  - `name: string`

                    Name of the tool. Matched exactly, including letter case.

                    minLength: 1, maxLength: 128

            - `server_tool_results: BetaManagedAgentsWebFetchURLSourceToolFilter or null`

              Which of the web_search and web_fetch tools' results contribute URLs that may be fetched. Null when not set, which allows both.

            - `user_input: BetaManagedAgentsWebFetchURLSourceUserInput or null`

              Whether URLs in the text of user messages may be fetched. Null when not set, which allows them.

              - `BetaManagedAgentsWebFetchURLSourceAll object`

                Every URL from this source may be fetched. This is the default.

              - `BetaManagedAgentsWebFetchURLSourceNone object`

                This source contributes no URLs that may be fetched.

          - `allowed_domains: optional array of string`

          - `blocked_domains: optional array of string`

          - `max_content_tokens: optional number or null`

            format: int32

        - `BetaManagedAgentsWebSearchToolConfig object`

          Configuration for the web_search tool.

          - `type: "web_search"`

          - `enabled: boolean`

          - `name: "web_search"`

          - `permission_policy: BetaManagedAgentsAlwaysAllowPolicy or BetaManagedAgentsAlwaysAskPolicy or BetaManagedAgentsAutoPolicy`

            Permission policy for tool execution.

            - `BetaManagedAgentsAlwaysAllowPolicy object`

              Tool calls are automatically approved without user confirmation.

            - `BetaManagedAgentsAlwaysAskPolicy object`

              Tool calls require user confirmation before execution.

            - `BetaManagedAgentsAutoPolicy object`

              The server decides each tool call individually. Based on the tool, its input, and the session content so far, it judges whether the call is safe to execute or high-risk: a safe call evaluates to allow, and a high-risk call evaluates to deny. If the server cannot reach a judgment, the call evaluates to ask or, for some causes, to deny (for example, when the organization is out of credits or has reached a spend limit).

          - `allowed_domains: optional array of string`

          - `blocked_domains: optional array of string`

          - `user_location: optional BetaManagedAgentsUserLocation or null`

            Approximate user location for search result localization.

            - `type: "approximate"`

              Location precision. Only "approximate" is supported.

            - `city: optional string or null`

              City name.

              minLength: 1, maxLength: 255

            - `country: optional string or null`

              Two-letter ISO 3166-1 alpha-2 country code, uppercase.

              pattern: ^[A-Z]{2}$

            - `region: optional string or null`

              Region or state name.

              minLength: 1, maxLength: 255

            - `timezone: optional string or null`

              IANA timezone identifier, e.g. "America/Los_Angeles".

              minLength: 1, maxLength: 255

      - `default_config: BetaManagedAgentsAgentToolsetDefaultConfig`

        Resolved default configuration for agent tools.

        - `enabled: boolean`

        - `permission_policy: BetaManagedAgentsAlwaysAllowPolicy or BetaManagedAgentsAlwaysAskPolicy or BetaManagedAgentsAutoPolicy`

          Permission policy for tool execution.

          - `BetaManagedAgentsAlwaysAllowPolicy object`

            Tool calls are automatically approved without user confirmation.

          - `BetaManagedAgentsAlwaysAskPolicy object`

            Tool calls require user confirmation before execution.

          - `BetaManagedAgentsAutoPolicy object`

            The server decides each tool call individually. Based on the tool, its input, and the session content so far, it judges whether the call is safe to execute or high-risk: a safe call evaluates to allow, and a high-risk call evaluates to deny. If the server cannot reach a judgment, the call evaluates to ask or, for some causes, to deny (for example, when the organization is out of credits or has reached a spend limit).

    - `BetaManagedAgentsMCPToolset object`

      - `type: "mcp_toolset"`

      - `configs: array of BetaManagedAgentsMCPToolConfig`

        - `enabled: boolean`

        - `name: string`

        - `permission_policy: BetaManagedAgentsAlwaysAllowPolicy or BetaManagedAgentsAlwaysAskPolicy or BetaManagedAgentsAutoPolicy`

          Permission policy for tool execution.

          - `BetaManagedAgentsAlwaysAllowPolicy object`

            Tool calls are automatically approved without user confirmation.

          - `BetaManagedAgentsAlwaysAskPolicy object`

            Tool calls require user confirmation before execution.

          - `BetaManagedAgentsAutoPolicy object`

            The server decides each tool call individually. Based on the tool, its input, and the session content so far, it judges whether the call is safe to execute or high-risk: a safe call evaluates to allow, and a high-risk call evaluates to deny. If the server cannot reach a judgment, the call evaluates to ask or, for some causes, to deny (for example, when the organization is out of credits or has reached a spend limit).

      - `default_config: BetaManagedAgentsMCPToolsetDefaultConfig`

        Resolved default configuration for all tools from an MCP server.

        - `enabled: boolean`

        - `permission_policy: BetaManagedAgentsAlwaysAllowPolicy or BetaManagedAgentsAlwaysAskPolicy or BetaManagedAgentsAutoPolicy`

          Permission policy for tool execution.

          - `BetaManagedAgentsAlwaysAllowPolicy object`

            Tool calls are automatically approved without user confirmation.

          - `BetaManagedAgentsAlwaysAskPolicy object`

            Tool calls require user confirmation before execution.

          - `BetaManagedAgentsAutoPolicy object`

            The server decides each tool call individually. Based on the tool, its input, and the session content so far, it judges whether the call is safe to execute or high-risk: a safe call evaluates to allow, and a high-risk call evaluates to deny. If the server cannot reach a judgment, the call evaluates to ask or, for some causes, to deny (for example, when the organization is out of credits or has reached a spend limit).

      - `mcp_server_name: string`

    - `BetaManagedAgentsCustomTool object`

      A custom tool as returned in API responses.

      - `type: "custom"`

      - `description: string`

      - `input_schema: BetaManagedAgentsCustomToolInputSchema`

        JSON Schema for custom tool input parameters.

        - `type: "object"`

        - `properties: optional map[unknown] or null`

        - `required: optional array of string or null`

      - `name: string`

      - `permission_policy: optional BetaManagedAgentsAlwaysAllowPolicy or BetaManagedAgentsAlwaysAskPolicy or BetaManagedAgentsAutoPolicy`

        Permission policy for this tool. Can be absent when no policy was set, in which case `always_allow` applies.

        - `BetaManagedAgentsAlwaysAllowPolicy object`

          Tool calls are automatically approved without user confirmation.

        - `BetaManagedAgentsAlwaysAskPolicy object`

          Tool calls require user confirmation before execution.

        - `BetaManagedAgentsAutoPolicy object`

          The server decides each tool call individually. Based on the tool, its input, and the session content so far, it judges whether the call is safe to execute or high-risk: a safe call evaluates to allow, and a high-risk call evaluates to deny. If the server cannot reach a judgment, the call evaluates to ask or, for some causes, to deny (for example, when the organization is out of credits or has reached a spend limit).

    - `BetaManagedAgentsMemoryToolset20261030 object`

      The memory toolset of an agent, with every default filled in.

      - `type: "memory_toolset_20261030"`

      - `configs: array of BetaManagedAgentsMemoryToolConfig`

        The entries sent in the request, in the same order. Empty if the request sent none.

        - `type: BetaManagedAgentsMemoryToolName`

          The same value as `name`.

          - `"memory_list"`

          - `"memory_read"`

          - `"memory_search"`

          - `"memory_write"`

          - `"memory_str_replace"`

          - `"memory_append"`

          - `"memory_delete"`

        - `enabled: boolean`

        - `name: BetaManagedAgentsMemoryToolName`

          Memory tool identifier. `memory_list`, `memory_read` and `memory_search` are read tools. `memory_write`, `memory_str_replace`, `memory_append` and `memory_delete` are write tools.

        - `permission_policy: BetaManagedAgentsAlwaysAllowPolicy or BetaManagedAgentsAlwaysAskPolicy or BetaManagedAgentsAutoPolicy`

          Permission policy for tool execution.

          - `BetaManagedAgentsAlwaysAllowPolicy object`

            Tool calls are automatically approved without user confirmation.

          - `BetaManagedAgentsAlwaysAskPolicy object`

            Tool calls require user confirmation before execution.

          - `BetaManagedAgentsAutoPolicy object`

            The server decides each tool call individually. Based on the tool, its input, and the session content so far, it judges whether the call is safe to execute or high-risk: a safe call evaluates to allow, and a high-risk call evaluates to deny. If the server cannot reach a judgment, the call evaluates to ask or, for some causes, to deny (for example, when the organization is out of credits or has reached a spend limit).

      - `default_config: BetaManagedAgentsAgentToolsetDefaultConfig`

        Resolved default configuration for agent tools.

  - `updated_at: string`

    When this version was written.

    format: date-time

  - `version: number`

    The agent's current version. Starts at 1 and increments when an update changes the agent.

    format: int32

  - `execution_identity: optional BetaManagedAgentsBedrockExecutionIdentity or null`

    The IAM role that a session of this agent can take when its create-session request names no role (see the description of `execution_identity` on create session). The value is an object: `{"type": "aws_role", "role_arn": "<role ARN>"}`. This field does not limit which roles the agent's sessions can use: a create-session request can name another role. This role is not the execution role of the session's sandbox. The field is null only for an agent that was stored with no role, which no request can create.

    - `BetaManagedAgentsAWSRoleExecutionIdentity object`

      An AWS IAM role principal as returned in API responses.

      - `type: "aws_role"`

      - `role_arn: string`

        The IAM role's ARN.
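
A custom tool can come back without `permission_policy`, so a client that reports policies has to apply the `always_allow` default itself. The following is a minimal sketch of that step, assuming `jq` is installed. The helper name `custom_tool_policies` is hypothetical.

```bash
# Hypothetical helper: prints "<name> <policy>" for each custom tool.
# Assumes jq is installed and the agent JSON arrives on stdin.
custom_tool_policies() {
  # An absent permission_policy yields null, so // substitutes the default.
  jq -r '.tools[]
    | select(.type == "custom")
    | "\(.name) \(.permission_policy.type // "always_allow")"'
}
```

For example, `custom_tool_policies < agent.json` reads a saved response (the file name is illustrative) and skips the built-in, MCP and memory toolsets.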

### Example

```bash
# Requires AWS_REGION, AGENT_ID and AWS credentials in the environment.
curl "https://bedrock.$AWS_REGION.amazonaws.com/anthropic/v1/agents/$AGENT_ID" \
    -H 'anthropic-version: 2026-10-21' \
    -H 'anthropic-beta: managed-agents-2026-04-01' \
    --aws-sigv4 "aws:amz:$AWS_REGION:bedrock" \
    --user "$AWS_ACCESS_KEY_ID:$AWS_SECRET_ACCESS_KEY" \
    -H "x-amz-security-token: $AWS_SESSION_TOKEN"
```

#### Response (200)

```json
{
  "id": "agent_011CZkYpogX7uDKUyvBTophP",
  "archived_at": null,
  "created_at": "2026-03-15T10:00:00Z",
  "created_by": {
    "arn": "arn:aws:iam::111122223333:role/ExampleRole",
    "role_id": "AROAEXAMPLEID",
    "type": "role_actor"
  },
  "description": "A general-purpose starter agent.",
  "mcp_servers": [
    {
      "gateway_arn": "arn:aws:bedrock-agentcore:us-east-1:111122223333:gateway/example-gateway-a1b2c3d4e5",
      "name": "example-mcp",
      "type": "aws_agentcore_gateway"
    }
  ],
  "metadata": {
    "foo": "bar"
  },
  "model": {
    "id": "us.anthropic.claude-sonnet-5-5",
    "effort": {
      "type": "low"
    },
    "inference_geo": "inference_geo",
    "speed": "standard"
  },
  "multiagent": null,
  "name": "My First Agent",
  "resource_arn": null,
  "skills": [
    {
      "path": "/workspace/skills",
      "type": "sandbox_path"
    }
  ],
  "system": "You are a general-purpose agent that can research, write code, run commands, and use connected tools to complete the user's task end to end.",
  "tools": [
    {
      "configs": [],
      "default_config": {
        "enabled": true,
        "permission_policy": {
          "type": "always_ask"
        }
      },
      "type": "agent_toolset_20260401"
    },
    {
      "configs": [],
      "default_config": {
        "enabled": true,
        "permission_policy": {
          "type": "always_ask"
        }
      },
      "mcp_server_name": "example-mcp",
      "type": "mcp_toolset"
    }
  ],
  "type": "agent",
  "updated_at": "2026-03-15T10:00:00Z",
  "version": 1,
  "execution_identity": {
    "role_arn": "arn:aws:iam::111122223333:role/ExampleAgentRole",
    "type": "aws_role"
  }
}
```
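
To pull the current version and the default IAM role out of a response like the one above, a small filter is usually enough. This is a sketch, assuming `jq` is installed; the helper name `agent_summary` and the `none` placeholder are hypothetical.

```bash
# Hypothetical helper: summarizes an agent response read from stdin.
# Assumes jq is installed.
agent_summary() {
  # execution_identity can be null or absent; "none" is an illustrative fallback.
  jq -r '"version \(.version), default role \(.execution_identity.role_arn // "none")"'
}
```

Comparing `version` before and after an update is one way to check whether the update changed the agent.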

## Update Agent

**POST** `/anthropic/v1/agents/{agent_id}`

Update Agent
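
The request body treats an omitted field, a null field and a null `metadata` key differently. This minimal sketch builds a body that uses all three. The name `Research Agent` and the `team` key are hypothetical values.

```bash
# "Research Agent" and the "team" key are hypothetical values.
# name:        replaced with the new string.
# description: cleared, because the value is null.
# metadata:    "team" is added or replaced, "foo" is deleted.
# Fields left out, such as model and system, keep their stored values.
body=$(cat <<'EOF'
{
  "name": "Research Agent",
  "description": null,
  "metadata": {"team": "research", "foo": null}
}
EOF
)
printf '%s\n' "$body"
```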

### Path parameters

- `agent_id: string`

  Unique identifier of the agent to update.

### Headers

- `"anthropic-version": optional string`

  The version of the Claude API you want to use.

  Read more about versioning and our version history [here](https://platform.claude.com/docs/en/api/versioning?sdk=http).

- `"anthropic-beta": optional array of AnthropicBeta`

  This endpoint is in beta: requests must send `managed-agents-2026-04-01` in this header.

  - `string`

  - `"computer-use-2024-10-22"`

  - `"computer-use-2025-01-24"`

  - `"output-128k-2025-02-19"`

  - `"mcp-client-2025-04-04"`

  - `"mcp-client-2025-11-20"`

  - `"dev-full-thinking-2025-05-14"`

  - `"interleaved-thinking-2025-05-14"`

  - `"code-execution-2025-05-22"`

  - `"context-1m-2025-08-07"`

  - `"context-management-2025-06-27"`

  - `"model-context-window-exceeded-2025-08-26"`

  - `"fast-mode-2026-02-01"`

  - `"output-300k-2026-03-24"`

  - `"user-profiles-2026-03-24"`

  - `"user-profiles-2026-08-18"`

  - `"user-profiles-2026-09-04"`

  - `"advisor-tool-2026-03-01"`

  - `"managed-agents-2026-04-01"`

  - `"dreaming-2026-04-21"`

  - `"thinking-token-count-2026-05-13"`

  - `"server-side-fallback-2026-06-01"`

  - `"server-side-fallback-2026-07-01"`

  - `"fallback-credit-2026-06-01"`

  - `"fallback-credit-2026-07-01"`

  - `"agent-memory-2026-07-22"`

  - `"mid-conversation-tool-changes-2026-07-01"`

  - `"compact-2026-01-12"`

  - `"computer-use-2025-11-24"`

  - `"mcp-tunnels-2026-06-22"`

  - `"structured-outputs-2025-11-13"`

  - `"task-budgets-2026-03-13"`

  - `"thinking-display-updates-2026-08-18"`

  - `"mid-conversation-output-config-2026-07-01"`

  - `"thinking-binding-controls-2026-08-01"`

  - `"mid-conversation-system-clear-at-2026-08-21"`

  - `"compact-2026-09-04"`

  - `"inline-tools-2026-09-15"`

  - `"mcp-client-2026-09-15"`

  - `"ce-plugins-2026-09-01"`

  - `"spend-limit-reads-2026-09-26"`

  - `"telemetry-destinations-2026-08-11"`

  - `"webhooks-2026-10-07"`

  - `"admin-user-sign-out-2026-10-08"`

  - `"message-threads-2026-08-12"`

  - `"analytics-usage-cost-2026-08-24"`

  - `"experimental-claude-tag-2026-10-21"`

  - `"admin-ip-allowlist-2026-10-22"`

  - `"ce-claude-code-managed-settings-2026-10-06"`

  - `"ce-connectors-2026-09-16"`

  - `"ce-project-tags-2026-10-09"`

  - `"efs-2026-10-01"`

  - `"google-managed-data-controls-2026-09-01"`

  - `"mcp-client-2026-11-21"`

  - `"platform-efs-attestation-2026-11-05"`

  - `"resumption-2026-10-08"`

  - `"thinking-display-titles-2026-12-01"`

  - `"user-profiles-billing-2026-10-01"`
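
The path parameter and headers above can be combined into one call. This sketch reuses the host, version header and SigV4 options from the earlier `curl` example and assumes they also apply to this endpoint. The helper name `update_agent` is hypothetical, and the `content-type` header is an assumption for a JSON body.

```bash
# Hypothetical helper: update_agent <agent_id> <json_body>
# Assumes AWS_REGION and AWS credentials are set in the environment.
update_agent() {
  # -d makes curl send a POST; the content-type header is an assumption.
  curl "https://bedrock.$AWS_REGION.amazonaws.com/anthropic/v1/agents/$1" \
      -H 'content-type: application/json' \
      -H 'anthropic-version: 2026-10-21' \
      -H 'anthropic-beta: managed-agents-2026-04-01' \
      --aws-sigv4 "aws:amz:$AWS_REGION:bedrock" \
      --user "$AWS_ACCESS_KEY_ID:$AWS_SECRET_ACCESS_KEY" \
      -H "x-amz-security-token: $AWS_SESSION_TOKEN" \
      -d "$2"
}
```

For example, `update_agent "$AGENT_ID" '{"system": null}'` would clear the system prompt.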

### Body parameters
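
Several parameters depend on each other: every MCP server must be referenced by an `mcp_toolset`, and skill folders need the `read` tool enabled. The sketch below builds one body that satisfies both rules and checks the gateway ARN against the documented pattern. The ARN, server name and skill path come from the sample response. The request shape of the `mcp_toolset` entry is assumed to mirror the response.

```bash
# Sample ARN from the response example, checked against the documented pattern.
gateway_arn='arn:aws:bedrock-agentcore:us-east-1:111122223333:gateway/example-gateway-a1b2c3d4e5'
arn_pattern='^arn:aws:bedrock-agentcore:[a-z]{2}(-[a-z]+)+-[0-9]:[0-9]{12}:gateway/([0-9a-z]-?){1,48}-[0-9a-z]{10}$'
printf '%s\n' "$gateway_arn" | grep -Eq "$arn_pattern" \
  || echo 'gateway_arn does not match the documented pattern' >&2

# Assumption: the mcp_toolset request entry mirrors the response shape.
# Its mcp_server_name matches the name given in mcp_servers.
body=$(cat <<EOF
{
  "model": {"id": "us.anthropic.claude-sonnet-5-5", "effort": "high"},
  "mcp_servers": [
    {"type": "aws_agentcore_gateway", "name": "example-mcp", "gateway_arn": "$gateway_arn"}
  ],
  "skills": [{"type": "sandbox_path", "path": "/workspace/skills"}],
  "multiagent": {"type": "coordinator", "agents": [{"type": "self"}]},
  "tools": [
    {
      "type": "agent_toolset_20260401",
      "configs": [
        {"name": "read", "enabled": true},
        {"name": "bash", "permission_policy": {"type": "always_ask"}}
      ]
    },
    {"type": "mcp_toolset", "mcp_server_name": "example-mcp"}
  ]
}
EOF
)
printf '%s\n' "$body"
```

All five fields are full replacements, so the body has to list every entry that should remain after the update.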

- `description: optional string or null`

  Description. Omit to preserve; send null to clear.

  maxLength: 2048

- `mcp_servers: optional array of BetaManagedAgentsGatewayMCPServerParams or null`

  MCP servers. Full replacement. Omit to preserve; send an empty array or null to clear. Names must be unique. Maximum 20. Every server must be referenced by an `mcp_toolset` in the agent's resulting `tools`; unreferenced servers are rejected.

  - `BetaManagedAgentsAWSAgentCoreGatewayMCPServerParams object`

    MCP server connection through an Amazon Bedrock AgentCore gateway.

    - `type: "aws_agentcore_gateway"`

    - `gateway_arn: string`

      ARN of the gateway. Each of an agent's servers must name a different gateway.

      minLength: 1, maxLength: 2048, pattern: ^arn:aws:bedrock-agentcore:[a-z]{2}(-[a-z]+)+-[0-9]:[0-9]{12}:gateway/([0-9a-z]-?){1,48}-[0-9a-z]{10}$

    - `name: string`

      Unique name for this server, referenced by `mcp_toolset` configurations. 1-255 characters.

      minLength: 1, maxLength: 255

- `metadata: optional map[string] or null`

  Changes to the metadata. Set a key to a string to add or replace it, or to null to delete it. Omit this field to keep the metadata as it is. Do not set the whole field to null, because that does not clear the metadata: the service either ignores the null or fails the request with a 400 error and saves nothing. To clear the metadata, set each key to null. The stored metadata is limited to 16 keys (up to 64 characters each) with values up to 512 characters.

- `model: optional string or BetaManagedAgentsBedrockModelConfigParams`

  Model identifier. Amazon Bedrock takes an inference profile ID, such as `us.anthropic.claude-sonnet-5-5`, sent as a string or as `id` in an object. The prefix of the ID, such as `us.`, `eu.` or `global.`, decides where the model runs. Amazon Bedrock rejects each of the following with a 400 error: a Claude model name (`claude-sonnet-5-5`), an ID with no geography prefix (`anthropic.claude-sonnet-5-5`) and an inference profile ARN. Full replacement. Omit to preserve. Cannot be cleared.

  - `string`

  - `BetaManagedAgentsBedrockModelConfigParams object`

    An object that names the model and sets additional options for how it is used.

    - `id: string`

      The inference profile ID of the model, such as `us.anthropic.claude-sonnet-5-5`.

      minLength: 1, maxLength: 256

    - `effort: optional "low" or "medium" or "high" or 2 more or BetaManagedAgentsEffortLow or BetaManagedAgentsEffortMedium or 3 more or null`

      How hard Claude works on each inference call. Accepts a bare level string (`"high"`) or an object (`{"type": "high"}`). When omitted, the model's default level applies, if the model has one. However, if an agent update omits `effort` and sends the model ID that is already stored, the stored level is kept as long as the model still accepts it.

      - `"low"`

        Low effort. Favors latency over reasoning depth.

      - `"medium"`

        Medium effort. Balances latency and reasoning depth.

      - `"high"`

        High effort. Favors reasoning depth.

      - `"xhigh"`

        Extra-high effort. Not all models accept this level.

      - `"max"`

        Maximum effort. Favors reasoning depth over latency.

      - `BetaManagedAgentsEffortLow object`

        Low effort. Favors latency over reasoning depth.

        - `type: "low"`

      - `BetaManagedAgentsEffortMedium object`

        Medium effort. Balances latency and reasoning depth.

        - `type: "medium"`

      - `BetaManagedAgentsEffortHigh object`

        High effort. Favors reasoning depth.

        - `type: "high"`

      - `BetaManagedAgentsEffortXHigh object`

        Extra-high effort. Not all models accept this level.

        - `type: "xhigh"`

      - `BetaManagedAgentsEffortMax object`

        Maximum effort. Favors reasoning depth over latency.

        - `type: "max"`

- `multiagent: optional BetaManagedAgentsBedrockMultiagentParams or null`

  Multiagent orchestration configuration. Amazon Bedrock supports only the `coordinator` type: a request with any other type fails with a 400 error. Full replacement. Omit to preserve; send null to clear.

  - `BetaManagedAgentsBedrockMultiagentCoordinatorParams object`

    A coordinator topology: the session's primary thread orchestrates work by spawning session threads, each running an agent drawn from the `agents` roster.

    - `type: "coordinator"`

    - `agents: array of BetaManagedAgentsBedrockMultiagentRosterEntryParams`

      Agents the coordinator may spawn as session threads. 1–20 entries. Each entry is an agent ID string, a versioned `{"type":"agent","id","version"}` reference, or `{"type":"self"}` to allow recursive self-invocation. Entries must reference distinct agents (after resolving `self` and string forms), with at most one `self`. No two entries can reference agents with the same name, ignoring letter case. Referenced agents must exist, must not be archived, and must not themselves have `multiagent` set (depth limit 1).

      - `string`

      - `BetaManagedAgentsAgentParams object`

        Specification for an agent. Provide a specific `version`, or use the short form `agent="agent_id"` for the most recent version.

        - `type: "agent"`

        - `id: string`

          The `agent` ID.

          minLength: 1, maxLength: 128

        - `version: optional number`

          The specific `agent` version to use. Omit to use the latest version. Must be at least 1 if specified.

          format: int32

      - `BetaManagedAgentsMultiagentSelfParams object`

        Sentinel roster entry meaning "the agent that owns this configuration". Resolved server-side to a concrete agent reference.

        - `type: "self"`

- `name: optional string`

  Human-readable name. Must be non-empty. Omit to preserve. Cannot be cleared.

  minLength: 1, maxLength: 256

- `skills: optional array of BetaManagedAgentsSandboxSkillParams or null`

  Folders of skills. Full replacement. Omit to preserve; send an empty array or null to clear. Maximum 20.

  - `BetaManagedAgentsSandboxPathSkillParams object`

    A folder in the session's sandbox that contains skills. The session's agent must have the `read` tool enabled.

    - `type: "sandbox_path"`

    - `path: string`

      Absolute path of the folder. Up to 1024 printable ASCII characters, with no ".." segment and no template variable. Cannot be `/mnt/memory` or anything under it, because sessions write there.

      minLength: 1, maxLength: 1024, pattern: ^/[\x20-\x7E]*$

  - `BetaManagedAgentsS3MountSkillParams object`

    An S3 folder that contains skills. It is mounted read-only at `mount_path` each time the session's sandbox starts. If S3 folders and files are not turned on for your account, any request that names this entry fails with a 400 error; ask your AWS contact to turn them on.

    The session's `environment_id` must name an AgentCore Runtime on platform version V2, or an endpoint of one, and that runtime's image must be able to mount S3 folders (the Claude Managed Agents for Amazon Bedrock guide shows how to build one). Otherwise the create-session request fails with a 400 error, or every start of the sandbox fails with `s3_mount_error`.

    The session's agent must have the `read` tool enabled. The sandbox's execution role, which is not the role in `execution_identity`, must be able to list and read the folder.

    - `type: "s3_mount"`

    - `mount_path: string`

      Where the folder is mounted in the sandbox: a path under `/mnt/` made of letters, digits, `.`, `_`, `-` and `/`, with no empty, "." or ".." segment and no trailing `/`. A segment is the text between two `/` characters, or the text after the last `/`. Up to 1024 characters in total, and up to 255 characters in each segment. Cannot be `/mnt/workspace`, `/mnt/memory`, or anything under either.

      maxLength: 1024, pattern: ^/mnt(/[A-Za-z0-9._-]+)+$

    - `region: string`

      AWS Region of the bucket, such as `us-east-1`.

      minLength: 1, maxLength: 32, pattern: ^[a-z]{2}(-[a-z]+)+-[0-9]+$

    - `s3_uri: string`

      The S3 folder, as `s3://bucket/folder/` with one or more folder names. Up to 1024 characters, counted after any `{session_id}` is filled in. The bucket must be a general purpose bucket. Use the bucket's name, not an access point alias. A folder name can be the template variable `{session_id}`. Send those characters as written: the service replaces them with each session's own ID when that session is created.

      maxLength: 1024, pattern: ^s3://[a-z0-9][a-z0-9.-]{1,61}[a-z0-9](/(\{session_id\}|[A-Za-z0-9][A-Za-z0-9._-]{0,254}))+/?$

- `system: optional string or null`

  System prompt. Omit to preserve; send null to clear.

  maxLength: 100000

- `tools: optional array of BetaManagedAgentsBedrockAgentToolParams or null`

  Tool configurations available to the agent. Full replacement. Omit to preserve; send an empty array or null to clear. Maximum 256. `web_fetch` and `web_search` are not supported on Amazon Bedrock: a `configs` entry that names either one fails with a 400 error.

  - `BetaManagedAgentsAgentToolset20260401Params object`

    Configuration for built-in agent tools. Use this to enable or disable groups of tools available to the agent.

    - `type: "agent_toolset_20260401"`

    - `configs: optional array of BetaManagedAgentsAgentToolConfigParams`

      Per-tool configuration overrides.

      - `BetaManagedAgentsBashToolConfigParams object`

        Configuration override for the bash tool.

        - `type: optional "bash"`

        - `name: "bash"`

          Must be "bash".

        - `enabled: optional boolean or null`

          Whether this tool is enabled and available to Claude. Overrides the default_config setting.

        - `permission_policy: optional BetaManagedAgentsAlwaysAllowPolicy or BetaManagedAgentsAlwaysAskPolicy or BetaManagedAgentsAutoPolicy or null`

          Permission policy for this tool. Controls whether tool calls are auto-approved or require confirmation.

          - `BetaManagedAgentsAlwaysAllowPolicy object`

            Tool calls are automatically approved without user confirmation.

            - `type: "always_allow"`

          - `BetaManagedAgentsAlwaysAskPolicy object`

            Tool calls require user confirmation before execution.

            - `type: "always_ask"`

          - `BetaManagedAgentsAutoPolicy object`

            The server decides each tool call individually. Based on the tool, its input, and the session content so far, it judges whether the call is safe to execute or high-risk: a safe call evaluates to allow, and a high-risk call evaluates to deny. If the server cannot reach a judgment, the call evaluates to ask or, for some causes, to deny (for example, when the organization is out of credits or has reached a spend limit).

            - `type: "auto"`

      - `BetaManagedAgentsEditToolConfigParams object`

        Configuration override for the edit tool.

        - `type: optional "edit"`

        - `name: "edit"`

          Must be "edit".

        - `enabled: optional boolean or null`

          Whether this tool is enabled and available to Claude. Overrides the default_config setting.

        - `permission_policy: optional BetaManagedAgentsAlwaysAllowPolicy or BetaManagedAgentsAlwaysAskPolicy or BetaManagedAgentsAutoPolicy or null`

          Permission policy for this tool. Controls whether tool calls are auto-approved or require confirmation.

          - `BetaManagedAgentsAlwaysAllowPolicy object`

            Tool calls are automatically approved without user confirmation.

          - `BetaManagedAgentsAlwaysAskPolicy object`

            Tool calls require user confirmation before execution.

          - `BetaManagedAgentsAutoPolicy object`

            The server decides each tool call individually. Based on the tool, its input, and the session content so far, it judges whether the call is safe to execute or high-risk: a safe call evaluates to allow, and a high-risk call evaluates to deny. If the server cannot reach a judgment, the call evaluates to ask or, for some causes, to deny (for example, when the organization is out of credits or has reached a spend limit).

      - `BetaManagedAgentsReadToolConfigParams object`

        Configuration override for the read tool.

        - `type: optional "read"`

        - `name: "read"`

          Must be "read".

        - `enabled: optional boolean or null`

          Whether this tool is enabled and available to Claude. Overrides the default_config setting.

        - `permission_policy: optional BetaManagedAgentsAlwaysAllowPolicy or BetaManagedAgentsAlwaysAskPolicy or BetaManagedAgentsAutoPolicy or null`

          Permission policy for this tool. Controls whether tool calls are auto-approved or require confirmation.

          - `BetaManagedAgentsAlwaysAllowPolicy object`

            Tool calls are automatically approved without user confirmation.

          - `BetaManagedAgentsAlwaysAskPolicy object`

            Tool calls require user confirmation before execution.

          - `BetaManagedAgentsAutoPolicy object`

            The server decides each tool call individually. It judges from the tool, its input, and the session content so far whether the call is safe to execute or high-risk, then evaluates a safe call to allow and a high-risk call to deny. A call the server cannot judge evaluates to ask or, for some causes, to deny (for example, when the organization is out of credits or has reached a spend limit).

      - `BetaManagedAgentsWriteToolConfigParams object`

        Configuration override for the write tool.

        - `type: optional "write"`

        - `name: "write"`

          Must be "write".

        - `enabled: optional boolean or null`

          Whether this tool is enabled and available to Claude. Overrides the `default_config` setting.

        - `permission_policy: optional BetaManagedAgentsAlwaysAllowPolicy or BetaManagedAgentsAlwaysAskPolicy or BetaManagedAgentsAutoPolicy or null`

          Permission policy for this tool. Controls whether tool calls are auto-approved or require confirmation.

          - `BetaManagedAgentsAlwaysAllowPolicy object`

            Tool calls are automatically approved without user confirmation.

          - `BetaManagedAgentsAlwaysAskPolicy object`

            Tool calls require user confirmation before execution.

          - `BetaManagedAgentsAutoPolicy object`

            The server decides each tool call individually. It judges from the tool, its input, and the session content so far whether the call is safe to execute or high-risk, then evaluates a safe call to allow and a high-risk call to deny. A call the server cannot judge evaluates to ask or, for some causes, to deny (for example, when the organization is out of credits or has reached a spend limit).

      - `BetaManagedAgentsGlobToolConfigParams object`

        Configuration override for the glob tool.

        - `type: optional "glob"`

        - `name: "glob"`

          Must be "glob".

        - `enabled: optional boolean or null`

          Whether this tool is enabled and available to Claude. Overrides the `default_config` setting.

        - `permission_policy: optional BetaManagedAgentsAlwaysAllowPolicy or BetaManagedAgentsAlwaysAskPolicy or BetaManagedAgentsAutoPolicy or null`

          Permission policy for this tool. Controls whether tool calls are auto-approved or require confirmation.

          - `BetaManagedAgentsAlwaysAllowPolicy object`

            Tool calls are automatically approved without user confirmation.

          - `BetaManagedAgentsAlwaysAskPolicy object`

            Tool calls require user confirmation before execution.

          - `BetaManagedAgentsAutoPolicy object`

            The server decides each tool call individually. It judges from the tool, its input, and the session content so far whether the call is safe to execute or high-risk, then evaluates a safe call to allow and a high-risk call to deny. A call the server cannot judge evaluates to ask or, for some causes, to deny (for example, when the organization is out of credits or has reached a spend limit).

      - `BetaManagedAgentsGrepToolConfigParams object`

        Configuration override for the grep tool.

        - `type: optional "grep"`

        - `name: "grep"`

          Must be "grep".

        - `enabled: optional boolean or null`

          Whether this tool is enabled and available to Claude. Overrides the `default_config` setting.

        - `permission_policy: optional BetaManagedAgentsAlwaysAllowPolicy or BetaManagedAgentsAlwaysAskPolicy or BetaManagedAgentsAutoPolicy or null`

          Permission policy for this tool. Controls whether tool calls are auto-approved or require confirmation.

          - `BetaManagedAgentsAlwaysAllowPolicy object`

            Tool calls are automatically approved without user confirmation.

          - `BetaManagedAgentsAlwaysAskPolicy object`

            Tool calls require user confirmation before execution.

          - `BetaManagedAgentsAutoPolicy object`

            The server decides each tool call individually. It judges from the tool, its input, and the session content so far whether the call is safe to execute or high-risk, then evaluates a safe call to allow and a high-risk call to deny. A call the server cannot judge evaluates to ask or, for some causes, to deny (for example, when the organization is out of credits or has reached a spend limit).

      - `BetaManagedAgentsWebFetchToolConfigParams object`

        Configuration override for the web_fetch tool.

        - `type: optional "web_fetch"`

        - `name: "web_fetch"`

          Must be "web_fetch".

        - `allowed_domains: optional array of string`

          Only fetch URLs whose host is one of these domains or a subdomain of one. Each entry is a plain hostname like "docs.example.com" (no scheme, port, or path). At most 64 entries; an empty list is rejected (omit the field instead). Cannot be combined with `blocked_domains`.

        - `blocked_domains: optional array of string`

          Never fetch URLs whose host is one of these domains or a subdomain of one. Each entry is a plain hostname like "ads.example.com" (no scheme, port, or path). At most 64 entries; an empty list is rejected (omit the field instead). Cannot be combined with `allowed_domains`.

        - `enabled: optional boolean or null`

          Whether this tool is enabled and available to Claude. Overrides the `default_config` setting.

        - `max_content_tokens: optional number or null`

          Maximum number of tokens of fetched text content to include in context per call. Does not apply to binary content such as PDFs.

          format: int32

        - `permission_policy: optional BetaManagedAgentsAlwaysAllowPolicy or BetaManagedAgentsAlwaysAskPolicy or BetaManagedAgentsAutoPolicy or null`

          Permission policy for this tool. Controls whether tool calls are auto-approved or require confirmation.

          - `BetaManagedAgentsAlwaysAllowPolicy object`

            Tool calls are automatically approved without user confirmation.

          - `BetaManagedAgentsAlwaysAskPolicy object`

            Tool calls require user confirmation before execution.

          - `BetaManagedAgentsAutoPolicy object`

            The server decides each tool call individually. It judges from the tool, its input, and the session content so far whether the call is safe to execute or high-risk, then evaluates a safe call to allow and a high-risk call to deny. A call the server cannot judge evaluates to ask or, for some causes, to deny (for example, when the organization is out of credits or has reached a spend limit).

        - `url_sources: optional BetaManagedAgentsWebFetchURLSourcesParams or null`

          Which sources contribute URLs the tool may fetch. Omit to allow every source.

          - `client_tool_results: optional BetaManagedAgentsWebFetchURLSourceToolFilterParams or null`

            Which custom tools' results contribute URLs that may be fetched: "all" (the default), "none", or an `only` or `except` list. Each name in a list must be a custom tool in the same `tools` array.

            - `BetaManagedAgentsWebFetchURLSourceShorthand = "all" or "none"`

              String form of a `url_sources` value that has no field other than its `type`: "all" means `{"type": "all"}` and "none" means `{"type": "none"}`.

              - `"all"`

              - `"none"`

            - `BetaManagedAgentsWebFetchURLSourceToolFilter = BetaManagedAgentsWebFetchURLSourceAll or BetaManagedAgentsWebFetchURLSourceNone or BetaManagedAgentsWebFetchURLSourceOnly or BetaManagedAgentsWebFetchURLSourceExcept`

              Which tools' results contribute URLs that may be fetched.

              - `BetaManagedAgentsWebFetchURLSourceAll object`

                Every URL from this source may be fetched. This is the default.

                - `type: "all"`

              - `BetaManagedAgentsWebFetchURLSourceNone object`

                This source contributes no URLs that may be fetched.

                - `type: "none"`

              - `BetaManagedAgentsWebFetchURLSourceOnly object`

                Only the named tools' results contribute URLs that may be fetched.

                - `type: "only"`

                - `tools: array of BetaManagedAgentsWebFetchURLSourceToolReference`

                  The tools whose results contribute. Between 1 and 128 entries, each with a different name. An empty list is rejected; use "none" to allow no tool's results.

                  - `type: "tool_reference"`

                    Must be "tool_reference".

                  - `name: string`

                    Name of the tool. Matched exactly; the comparison is case-sensitive.

                    minLength: 1, maxLength: 128

              - `BetaManagedAgentsWebFetchURLSourceExcept object`

                Every tool's results contribute URLs that may be fetched, except the named tools' results.

                - `type: "except"`

                - `tools: array of BetaManagedAgentsWebFetchURLSourceToolReference`

                  The tools whose results do not contribute. Between 1 and 128 entries, each with a different name. An empty list is rejected; use "all" to include every tool's results.

                  - `type: "tool_reference"`

                    Must be "tool_reference".

                  - `name: string`

                    Name of the tool. Matched exactly; the comparison is case-sensitive.

                    minLength: 1, maxLength: 128

          - `server_tool_results: optional BetaManagedAgentsWebFetchURLSourceToolFilterParams or null`

            Which of the `web_search` and `web_fetch` tools' results contribute URLs that may be fetched: "all" (the default), "none", or an `only` or `except` list. Each name in a list must be "web_search" or "web_fetch".

          - `user_input: optional BetaManagedAgentsWebFetchURLSourceUserInputParams or null`

            Whether URLs in the text of user messages may be fetched: "all" (the default) or "none".

            - `BetaManagedAgentsWebFetchURLSourceShorthand = "all" or "none"`

              String form of a `url_sources` value that has no field other than its `type`: "all" means `{"type": "all"}` and "none" means `{"type": "none"}`.

            - `BetaManagedAgentsWebFetchURLSourceUserInput = BetaManagedAgentsWebFetchURLSourceAll or BetaManagedAgentsWebFetchURLSourceNone`

              Whether URLs in the text of user messages may be fetched.

              - `BetaManagedAgentsWebFetchURLSourceAll object`

                Every URL from this source may be fetched. This is the default.

              - `BetaManagedAgentsWebFetchURLSourceNone object`

                This source contributes no URLs that may be fetched.

      - `BetaManagedAgentsWebSearchToolConfigParams object`

        Configuration override for the web_search tool.

        - `type: optional "web_search"`

        - `name: "web_search"`

          Must be "web_search".

        - `allowed_domains: optional array of string`

          Only return search results whose host is one of these domains or a subdomain of one. Each entry is a plain hostname like "docs.example.com" (no scheme or port; an optional path suffix is accepted). At most 64 entries; an empty list is rejected (omit the field instead). Cannot be combined with `blocked_domains`.

        - `blocked_domains: optional array of string`

          Never return search results whose host is one of these domains or a subdomain of one. Each entry is a plain hostname like "ads.example.com" (no scheme or port; an optional path suffix is accepted). At most 64 entries; an empty list is rejected (omit the field instead). Cannot be combined with `allowed_domains`.

        - `enabled: optional boolean or null`

          Whether this tool is enabled and available to Claude. Overrides the `default_config` setting.

        - `permission_policy: optional BetaManagedAgentsAlwaysAllowPolicy or BetaManagedAgentsAlwaysAskPolicy or BetaManagedAgentsAutoPolicy or null`

          Permission policy for this tool. Controls whether tool calls are auto-approved or require confirmation.

          - `BetaManagedAgentsAlwaysAllowPolicy object`

            Tool calls are automatically approved without user confirmation.

          - `BetaManagedAgentsAlwaysAskPolicy object`

            Tool calls require user confirmation before execution.

          - `BetaManagedAgentsAutoPolicy object`

            The server decides each tool call individually. It judges from the tool, its input, and the session content so far whether the call is safe to execute or high-risk, then evaluates a safe call to allow and a high-risk call to deny. A call the server cannot judge evaluates to ask or, for some causes, to deny (for example, when the organization is out of credits or has reached a spend limit).

        - `user_location: optional BetaManagedAgentsUserLocation or null`

          Approximate user location for search result localization.

          - `type: "approximate"`

            Location precision. Only "approximate" is supported.

          - `city: optional string or null`

            City name.

            minLength: 1, maxLength: 255

          - `country: optional string or null`

            Two-letter ISO 3166-1 country code, uppercase.

            pattern: ^[A-Z]{2}$

          - `region: optional string or null`

            Region or state name.

            minLength: 1, maxLength: 255

          - `timezone: optional string or null`

            IANA timezone identifier, e.g. "America/Los_Angeles".

            minLength: 1, maxLength: 255

    - `default_config: optional BetaManagedAgentsAgentToolsetDefaultConfigParams or null`

      Default configuration applied to all tools in this set.

      - `enabled: optional boolean or null`

        Whether tools are enabled and available to Claude by default. Defaults to true if not specified.

      - `permission_policy: optional BetaManagedAgentsAlwaysAllowPolicy or BetaManagedAgentsAlwaysAskPolicy or BetaManagedAgentsAutoPolicy or null`

        Default permission policy for tools. Controls whether tool calls are auto-approved or require confirmation.

        - `BetaManagedAgentsAlwaysAllowPolicy object`

          Tool calls are automatically approved without user confirmation.

        - `BetaManagedAgentsAlwaysAskPolicy object`

          Tool calls require user confirmation before execution.

        - `BetaManagedAgentsAutoPolicy object`

          The server decides each tool call individually. It judges from the tool, its input, and the session content so far whether the call is safe to execute or high-risk, then evaluates a safe call to allow and a high-risk call to deny. A call the server cannot judge evaluates to ask or, for some causes, to deny (for example, when the organization is out of credits or has reached a spend limit).

  - `BetaManagedAgentsMCPToolsetParams object`

    Configuration for tools from an MCP server defined in `mcp_servers`.

    - `type: "mcp_toolset"`

    - `mcp_server_name: string`

      Name of the MCP server. Must match a server name from the `mcp_servers` array. 1-255 characters.

      minLength: 1, maxLength: 255

    - `configs: optional array of BetaManagedAgentsMCPToolConfigParams`

      Per-tool configuration overrides.

      - `name: string`

        Name of the MCP tool to configure. 1-128 characters.

        minLength: 1, maxLength: 128

      - `enabled: optional boolean or null`

        Whether this tool is enabled. Overrides the `default_config` setting.

      - `permission_policy: optional BetaManagedAgentsAlwaysAllowPolicy or BetaManagedAgentsAlwaysAskPolicy or BetaManagedAgentsAutoPolicy or null`

        Permission policy for this tool. Overrides the `default_config` setting.

        - `BetaManagedAgentsAlwaysAllowPolicy object`

          Tool calls are automatically approved without user confirmation.

        - `BetaManagedAgentsAlwaysAskPolicy object`

          Tool calls require user confirmation before execution.

        - `BetaManagedAgentsAutoPolicy object`

          The server decides each tool call individually. It judges from the tool, its input, and the session content so far whether the call is safe to execute or high-risk, then evaluates a safe call to allow and a high-risk call to deny. A call the server cannot judge evaluates to ask or, for some causes, to deny (for example, when the organization is out of credits or has reached a spend limit).

    - `default_config: optional BetaManagedAgentsMCPToolsetDefaultConfigParams or null`

      Default configuration for all tools from this server.

      - `enabled: optional boolean or null`

        Whether tools are enabled by default. Defaults to true if not specified.

      - `permission_policy: optional BetaManagedAgentsAlwaysAllowPolicy or BetaManagedAgentsAlwaysAskPolicy or BetaManagedAgentsAutoPolicy or null`

        Default permission policy for tools from this server.

        - `BetaManagedAgentsAlwaysAllowPolicy object`

          Tool calls are automatically approved without user confirmation.

        - `BetaManagedAgentsAlwaysAskPolicy object`

          Tool calls require user confirmation before execution.

        - `BetaManagedAgentsAutoPolicy object`

          The server decides each tool call individually. It judges from the tool, its input, and the session content so far whether the call is safe to execute or high-risk, then evaluates a safe call to allow and a high-risk call to deny. A call the server cannot judge evaluates to ask or, for some causes, to deny (for example, when the organization is out of credits or has reached a spend limit).

  - `BetaManagedAgentsCustomToolParams object`

    A custom tool that the API client, rather than the agent, runs. Calls reach the client as `agent.custom_tool_use` events, and each event says what the client does next. The tool's `permission_policy` sets how the server decides each call: it allows the call (`always_allow`), asks for a `user.tool_confirmation` first (`always_ask`), or judges each call individually and allows it, asks for confirmation, or denies it (`auto`).

    - `type: "custom"`

    - `description: string`

      Description of what the tool does, shown to the agent to help it decide when to use the tool.

      minLength: 1

    - `input_schema: BetaManagedAgentsCustomToolInputSchema`

      JSON Schema defining the expected input parameters for the tool.

      - `type: "object"`

      - `properties: optional map[unknown] or null`

      - `required: optional array of string or null`

    - `name: string`

      Unique name for the tool. 1-128 characters; letters, digits, underscores, and hyphens.

      minLength: 1, maxLength: 128, pattern: ^[a-zA-Z0-9_-]{1,128}$

    - `permission_policy: optional BetaManagedAgentsAlwaysAllowPolicy or BetaManagedAgentsAlwaysAskPolicy or BetaManagedAgentsAutoPolicy or null`

      Permission policy for this tool, evaluated by the server for each call. The decision is in `evaluated_permission` on the call's `agent.custom_tool_use` event. On allow, the client runs the tool and sends `user.custom_tool_result`. On ask, the client first answers with a `user.tool_confirmation` naming the event ID; if it allowed the call, it then runs the tool and sends `user.custom_tool_result` for the same ID. On deny, the client does not run the tool: the server itself closes the call with an error result, any result the client sends for that ID has no effect, and the agent continues. Defaults to `always_allow`.

      - `BetaManagedAgentsAlwaysAllowPolicy object`

        Tool calls are automatically approved without user confirmation.

      - `BetaManagedAgentsAlwaysAskPolicy object`

        Tool calls require user confirmation before execution.

      - `BetaManagedAgentsAutoPolicy object`

        The server decides each tool call individually. It judges from the tool, its input, and the session content so far whether the call is safe to execute or high-risk, then evaluates a safe call to allow and a high-risk call to deny. A call the server cannot judge evaluates to ask or, for some causes, to deny (for example, when the organization is out of credits or has reached a spend limit).

  - `BetaManagedAgentsMemoryToolset20261030Params object`

    Gives an agent the memory tools, through which it reads and writes the memory stores attached to its session. An entry with `type` alone enables every memory tool with `always_allow`.

    A thread is offered a memory tool only if its own agent's entry enables it and the session has a `memory_store` resource. A tool that writes also needs a store attached as `read_write`.

    - `type: "memory_toolset_20261030"`

    - `configs: optional array of BetaManagedAgentsMemoryToolConfigParams or null`

      Per-tool configuration overrides. Null is treated as an empty array.

      - `type: optional BetaManagedAgentsMemoryToolName`

        Optional. Must equal `name`.

        - `"memory_list"`

        - `"memory_read"`

        - `"memory_search"`

        - `"memory_write"`

        - `"memory_str_replace"`

        - `"memory_append"`

        - `"memory_delete"`

      - `name: BetaManagedAgentsMemoryToolName`

        The memory tool this entry configures. At most one entry per tool.

      - `enabled: optional boolean or null`

        Whether this tool is enabled and available to Claude. Overrides the `default_config` setting.

      - `permission_policy: optional BetaManagedAgentsAlwaysAllowPolicy or BetaManagedAgentsAlwaysAskPolicy or BetaManagedAgentsAutoPolicy or null`

        Permission policy for this tool. Overrides the `default_config` setting.

        - `BetaManagedAgentsAlwaysAllowPolicy object`

          Tool calls are automatically approved without user confirmation.

        - `BetaManagedAgentsAlwaysAskPolicy object`

          Tool calls require user confirmation before execution.

        - `BetaManagedAgentsAutoPolicy object`

          The server decides each tool call individually. It judges from the tool, its input, and the session content so far whether the call is safe to execute or high-risk, then evaluates a safe call to allow and a high-risk call to deny. A call the server cannot judge evaluates to ask or, for some causes, to deny (for example, when the organization is out of credits or has reached a spend limit).

    - `default_config: optional BetaManagedAgentsAgentToolsetDefaultConfigParams or null`

      Default configuration applied to all tools in this set. Defaults: `enabled` true, `permission_policy` `always_allow`.

- `version: optional number or null`

  The agent's current version, used to prevent concurrent overwrites. Obtain this value from a create or retrieve response. Must be at least 1 if specified. When supplied, the request fails if it does not match the server's current version; omit, or send null, to apply the update unconditionally.

  format: int32
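
The `allowed_domains` and `blocked_domains` rules for `web_fetch` can be mirrored on the client to catch mistakes before a request is sent. This is a minimal sketch of those rules as described above, not the server's own check; the helper names (`check_domain_lists`, `host_matches`, `domain_permits`) and the example domains are hypothetical.

```python
from urllib.parse import urlsplit


def check_domain_lists(config):
    """Hypothetical helper: reject list combinations the reference disallows."""
    allowed = config.get("allowed_domains")
    blocked = config.get("blocked_domains")
    if allowed is not None and blocked is not None:
        raise ValueError("allowed_domains and blocked_domains cannot be combined")
    for domains in (allowed, blocked):
        # An empty list is rejected, and a list holds at most 64 entries.
        if domains is not None and not 1 <= len(domains) <= 64:
            raise ValueError("a domain list must have 1 to 64 entries")


def host_matches(host, domains):
    """Hypothetical helper: True if host is a listed domain or a subdomain of one."""
    return any(host == d or host.endswith("." + d) for d in domains)


def domain_permits(config, url):
    """Hypothetical helper: apply only the domain lists (url_sources is ignored)."""
    host = urlsplit(url).hostname or ""
    if config.get("allowed_domains") is not None:
        return host_matches(host, config["allowed_domains"])
    if config.get("blocked_domains") is not None:
        return not host_matches(host, config["blocked_domains"])
    return True


# Example web_fetch override; the domain and token limit are placeholders.
web_fetch_config = {
    "name": "web_fetch",
    "allowed_domains": ["example.com"],
    "max_content_tokens": 10000,
}
check_domain_lists(web_fetch_config)
print(domain_permits(web_fetch_config, "https://docs.example.com/a"))  # True
print(domain_permits(web_fetch_config, "https://notexample.com/a"))    # False
```

Matching on `"." + d` rather than on the bare suffix keeps `notexample.com` from counting as a subdomain of `example.com`.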
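
A `url_sources` filter accepts either a string shorthand or an object. The sketch below shows how the four filter types decide whether a tool's results contribute URLs. The helper names (`normalize_filter`, `contributes`) and the tool name `lookup_ticket` are hypothetical, and treating a null filter as the "all" default is an assumption.

```python
def normalize_filter(value):
    """Hypothetical helper: expand the string shorthand into its object form."""
    if value is None:
        return {"type": "all"}  # Assumption: null behaves like the default.
    if isinstance(value, str):
        return {"type": value}
    return value


def contributes(value, tool_name):
    """Hypothetical helper: do this tool's results contribute fetchable URLs?"""
    source_filter = normalize_filter(value)
    kind = source_filter["type"]
    if kind in ("all", "none"):
        return kind == "all"
    # Names are compared exactly, so the lookup is case-sensitive.
    named = tool_name in {tool["name"] for tool in source_filter["tools"]}
    return named if kind == "only" else not named


url_sources = {
    "user_input": "all",
    "client_tool_results": "none",
    "server_tool_results": {
        "type": "only",
        "tools": [{"type": "tool_reference", "name": "web_search"}],
    },
}
print(contributes(url_sources["server_tool_results"], "web_search"))     # True
print(contributes(url_sources["server_tool_results"], "web_fetch"))      # False
print(contributes(url_sources["client_tool_results"], "lookup_ticket"))  # False
```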
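
The allow, ask, and deny flow for a custom tool can be sketched as a small client-side handler. The tool `lookup_ticket`, the handler, and the `confirm`, `run_tool`, and `send` callbacks are hypothetical stand-ins rather than SDK calls. It is also an assumption that the event ID is in `id` and that `evaluated_permission` holds the strings `"allow"`, `"ask"`, or `"deny"`.

```python
import re

# Hypothetical custom tool definition using the fields listed above.
custom_tool = {
    "type": "custom",
    "name": "lookup_ticket",
    "description": "Look up a support ticket by its ID.",
    "input_schema": {
        "type": "object",
        "properties": {"ticket_id": {"type": "string"}},
        "required": ["ticket_id"],
    },
    "permission_policy": {"type": "auto"},
}
if not re.fullmatch(r"[a-zA-Z0-9_-]{1,128}", custom_tool["name"]):
    raise ValueError("invalid custom tool name")


def handle_custom_tool_use(event, confirm, run_tool, send):
    """Hypothetical handler for one agent.custom_tool_use event."""
    # Assumption: the decision is "allow", "ask", or "deny"; the ID is in "id".
    decision = event["evaluated_permission"]
    if decision == "deny":
        return  # The server closes the call itself, so send nothing.
    if decision == "ask":
        approved = confirm(event)
        send("user.tool_confirmation", event["id"], approved)
        if not approved:
            return
    send("user.custom_tool_result", event["id"], run_tool(event))


# Record outgoing messages in a list instead of sending them anywhere.
sent = []
handle_custom_tool_use(
    {"id": "evt_1", "evaluated_permission": "ask"},
    confirm=lambda event: True,
    run_tool=lambda event: "ticket found",
    send=lambda kind, event_id, payload: sent.append((kind, event_id, payload)),
)
print([kind for kind, _, _ in sent])
# ['user.tool_confirmation', 'user.custom_tool_result']
```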
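
Per-tool `configs` override `default_config`, which in turn overrides the documented defaults. This minimal sketch applies that layering to the memory toolset and then filters by the attached store. The helpers `resolve` and `offered_tools` are hypothetical.

```python
MEMORY_TOOLS = [
    "memory_list", "memory_read", "memory_search", "memory_write",
    "memory_str_replace", "memory_append", "memory_delete",
]
# These four tools write, so they need a read_write store.
WRITING_TOOLS = {"memory_write", "memory_str_replace", "memory_append", "memory_delete"}


def resolve(entry, tool_name):
    """Hypothetical helper: effective settings for one tool in a toolset entry."""
    defaults = entry.get("default_config", {})
    overrides = {config["name"]: config for config in entry.get("configs") or []}
    override = overrides.get(tool_name, {})

    def pick(field, fallback):
        # The per-tool entry overrides default_config.
        for layer in (override, defaults):
            if field in layer:
                return layer[field]
        return fallback

    return {
        "enabled": pick("enabled", True),
        "permission_policy": pick("permission_policy", {"type": "always_allow"}),
    }


def offered_tools(entry, has_store, has_read_write_store):
    """Hypothetical helper: memory tools a thread would be offered."""
    if not has_store:
        return []
    return [
        name for name in MEMORY_TOOLS
        if resolve(entry, name)["enabled"]
        and (has_read_write_store or name not in WRITING_TOOLS)
    ]


entry = {
    "type": "memory_toolset_20261030",
    "configs": [
        {"name": "memory_delete", "enabled": False},
        {"name": "memory_write", "permission_policy": {"type": "always_ask"}},
    ],
}
print(offered_tools(entry, has_store=True, has_read_write_store=False))
# ['memory_list', 'memory_read', 'memory_search']
```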
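
The `version` field supports optimistic concurrency: read the agent, send its version with the update, and read again if the versions no longer match. The sketch below uses an in-memory stand-in instead of HTTP calls. `FakeAgentStore`, `VersionConflict`, and `update_with_retry` are hypothetical.

```python
class VersionConflict(Exception):
    """Hypothetical stand-in for the error returned on a version mismatch."""


class FakeAgentStore:
    """Hypothetical in-memory stand-in for the retrieve and update requests."""

    def __init__(self):
        self.agent = {"version": 1, "metadata": {}}

    def retrieve(self):
        return dict(self.agent)

    def update(self, changes, version=None):
        # A supplied version must match; None applies the update unconditionally.
        if version is not None and version != self.agent["version"]:
            raise VersionConflict(f"stale version {version}")
        # The stand-in's own counter, so that an older version no longer matches.
        self.agent = {**self.agent, **changes, "version": self.agent["version"] + 1}
        return dict(self.agent)


def update_with_retry(store, make_changes, attempts=3):
    """Hypothetical helper: rebuild the changes from fresh state on each attempt."""
    for _ in range(attempts):
        current = store.retrieve()
        try:
            return store.update(make_changes(current), version=current["version"])
        except VersionConflict:
            continue  # Another writer got there first, so read again.
    raise VersionConflict("gave up after repeated conflicts")


store = FakeAgentStore()
updated = update_with_retry(
    store, lambda agent: {"metadata": {**agent["metadata"], "team": "support"}}
)
print(updated["metadata"])  # {'team': 'support'}
```

Recomputing the changes from the latest read matters: resending the same payload with a newer version would overwrite the other writer's change, which is what the check exists to prevent.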

### Returns

- `BetaManagedAgentsBedrockAgent object`

  A Managed Agents `agent` on Amazon Bedrock.

  - `type: "agent"`

  - `id: string`

    Unique identifier of the agent.

    pattern: ^agent_(local_)?01[1-9A-HJ-NP-Za-km-z]{22}$

  - `archived_at: string or null`

    When the agent was archived. Null if not archived.

    format: date-time

  - `created_at: string`

    When version 1 was created. The same on every version.

    format: date-time

  - `created_by: BetaManagedAgentsCallerIdentity or null`

    The caller that created the agent. The same on every version. Null when no creator was recorded.

    - `BetaManagedAgentsPersonActor object`

      A person who signed in through an identity provider.

      - `type: "person_actor"`

      - `issuer: string`

        The person's identity provider.

        maxLength: 512

      - `subject: string`

        The person's subject at that identity provider.

        maxLength: 1024

    - `BetaManagedAgentsRoleActor object`

      An IAM role.

      - `type: "role_actor"`

      - `arn: string`

        The IAM role's ARN.

        maxLength: 768

      - `role_id: string`

        The IAM role's unique ID.

        maxLength: 128

    - `BetaManagedAgentsIAMUserActor object`

      An IAM user.

      - `type: "iam_user_actor"`

      - `arn: string`

        The IAM user's ARN at the time of the request. Renaming the user changes its ARN and not its ID.

        maxLength: 768

      - `iam_user_id: string`

        The IAM user's unique ID.

        maxLength: 128

    - `BetaManagedAgentsRootUserActor object`

      The root user of an AWS account.

      - `type: "root_user_actor"`

      - `arn: string`

        The root user's ARN.

        maxLength: 768

  - `description: string or null`

    Description of what the agent does. Null until set.

  - `mcp_servers: array of BetaManagedAgentsGatewayMCPServer`

    MCP servers the agent connects to.

    - `BetaManagedAgentsAWSAgentCoreGatewayMCPServer object`

      MCP server connection through an Amazon Bedrock AgentCore gateway as returned in API responses.

      - `type: "aws_agentcore_gateway"`

      - `gateway_arn: string`

        ARN of the gateway.

      - `name: string`

        Unique name of this server, referenced by `mcp_toolset` configurations.

  - `metadata: map[string]`

    Arbitrary key-value metadata.

  - `model: BetaManagedAgentsModelConfig`

    Model the agent uses.

    - `id: BetaManagedAgentsModel`

      The model that will power your agent.

      See [models](https://docs.anthropic.com/en/docs/models-overview) for additional details and options.

      - `"claude-opus-5-6"`

        Powerful intelligence for coding, knowledge work, and long-running agents

      - `"claude-sonnet-5-6"`

        Efficient model for coding and agents

      - `"claude-fable-5-2"`

        Built for the most ambitious work in coding, enterprise workflows, and the sciences

      - `"claude-haiku-5-5"`

        Fastest model for high-volume, real-time tasks

      - `"claude-sonnet-5-5"`

        Efficient model for coding and agents

      - `"claude-opus-5-5"`

        Powerful intelligence for coding, knowledge work, and long-running agents

      - `"claude-fable-5-1"`

        Frontier intelligence for ambitious tasks across coding, scientific discovery, and enterprise workflows

      - `"claude-sonnet-5"`

        Efficient model for coding and agents

      - `"claude-fable-5"`

        Next generation of intelligence for the hardest knowledge work and coding problems

      - `"claude-opus-5"`

        Powerful intelligence for long-running agents and coding

      - `"claude-opus-4-8"`

        Powerful intelligence for long-running agents and coding

      - `"claude-opus-4-7"`

        Powerful intelligence for long-running agents and coding

      - `"claude-opus-4-6"`

        Powerful intelligence for long-running agents and coding

      - `"claude-sonnet-4-6"`

        Best combination of speed and intelligence

      - `"claude-haiku-4-5"`

      - `"claude-haiku-4-5-20251001"`

      - `"claude-opus-4-5"`

        **Deprecated**: Will reach end-of-life on January 22, 2027. Please migrate to claude-opus-5-5. Visit https://docs.anthropic.com/en/docs/resources/model-deprecations for more information.

        Powerful intelligence for long-running agents and coding

      - `"claude-opus-4-5-20251101"`

        **Deprecated**: Will reach end-of-life on January 22, 2027. Please migrate to claude-opus-5-5. Visit https://docs.anthropic.com/en/docs/resources/model-deprecations for more information.

        Powerful intelligence for long-running agents and coding

      - `string`

    - `effort: optional BetaManagedAgentsEffortLow or BetaManagedAgentsEffortMedium or BetaManagedAgentsEffortHigh or 2 more`

      How hard Claude works on each inference call. One of `low`, `medium`, `high`, `xhigh`, `max`. Always present; resolved to the per-model default at save time when not supplied.

      - `BetaManagedAgentsEffortLow object`

        Low effort. Favors latency over reasoning depth.

        - `type: "low"`

      - `BetaManagedAgentsEffortMedium object`

        Medium effort. Balances latency and reasoning depth.

        - `type: "medium"`

      - `BetaManagedAgentsEffortHigh object`

        High effort. Favors reasoning depth.

        - `type: "high"`

      - `BetaManagedAgentsEffortXHigh object`

        Extra-high effort. Not all models accept this level.

        - `type: "xhigh"`

      - `BetaManagedAgentsEffortMax object`

        Maximum effort. Favors reasoning depth over latency.

        - `type: "max"`

    - `inference_geo: optional string`

      Geographic region for model inference. When unset, requests fall back to the workspace's `default_inference_geo`.

    - `speed: optional "standard" or "fast"`

      Inference speed mode. `fast` provides significantly faster output token generation at premium pricing. Defaults to `standard`. Not all models support `fast`; invalid combinations are rejected at create time.

      - `"standard"`

      - `"fast"`

  - `multiagent: BetaManagedAgentsBedrockMultiagent or null`

    Multiagent orchestration configuration. Null when the agent is single-threaded.

    - `BetaManagedAgentsBedrockMultiagentCoordinator object`

      Resolved coordinator topology with a concrete agent roster.

      - `type: "coordinator"`

      - `agents: array of BetaManagedAgentsBedrockMultiagentRosterEntry`

        Agents the coordinator may spawn as session threads, each resolved to a specific version.

        - `BetaManagedAgentsAgentReference object`

          A resolved agent reference with a concrete version.

          - `type: "agent"`

          - `id: string`

          - `version: number`

            format: int32

  - `name: string`

    Human-readable name of the agent.

  - `resource_arn: string or null`

    ARN of the agent itself, not of an IAM role. It never changes. Null for an agent that was created without one.

    maxLength: 512

  - `skills: array of BetaManagedAgentsSandboxSkill`

    Folders of skills available to the agent.

    - `BetaManagedAgentsSandboxPathSkill object`

      A folder in the session's sandbox that contains skills, as returned in API responses.

      - `type: "sandbox_path"`

      - `path: string`

        Absolute path of the folder.

    - `BetaManagedAgentsS3MountSkill object`

      An S3 folder that contains skills, as returned in API responses.

      - `type: "s3_mount"`

      - `mount_path: string`

        Where the folder is mounted in the sandbox.

      - `region: string`

        AWS Region of the bucket.

      - `s3_uri: string`

        The S3 folder, with exactly one trailing `/`. `{session_id}` is returned as written.

  - `system: string or null`

    System prompt. Null until set.

  - `tools: array of BetaManagedAgentsBedrockAgentTool`

    Tool configurations available to the agent, with every default filled in.

    - `BetaManagedAgentsAgentToolset20260401 object`

      - `type: "agent_toolset_20260401"`

      - `configs: array of BetaManagedAgentsAgentToolConfig`

        - `BetaManagedAgentsBashToolConfig object`

          Configuration for the bash tool.

          - `type: "bash"`

          - `enabled: boolean`

          - `name: "bash"`

          - `permission_policy: BetaManagedAgentsAlwaysAllowPolicy or BetaManagedAgentsAlwaysAskPolicy or BetaManagedAgentsAutoPolicy`

            Permission policy for tool execution.

            - `BetaManagedAgentsAlwaysAllowPolicy object`

              Tool calls are automatically approved without user confirmation.

              - `type: "always_allow"`

            - `BetaManagedAgentsAlwaysAskPolicy object`

              Tool calls require user confirmation before execution.

              - `type: "always_ask"`

            - `BetaManagedAgentsAutoPolicy object`

              The server decides each tool call individually. From the tool, its input, and the session content so far, it judges whether the call is safe to execute or high-risk, then allows safe calls and denies high-risk ones. When the server cannot reach a judgment, the call evaluates to ask, or for some causes to deny, for example when the organization is out of credits or has reached a spend limit.

              - `type: "auto"`

        - `BetaManagedAgentsEditToolConfig object`

          Configuration for the edit tool.

          - `type: "edit"`

          - `enabled: boolean`

          - `name: "edit"`

          - `permission_policy: BetaManagedAgentsAlwaysAllowPolicy or BetaManagedAgentsAlwaysAskPolicy or BetaManagedAgentsAutoPolicy`

            Permission policy for tool execution.

            - `BetaManagedAgentsAlwaysAllowPolicy object`

              Tool calls are automatically approved without user confirmation.

            - `BetaManagedAgentsAlwaysAskPolicy object`

              Tool calls require user confirmation before execution.

            - `BetaManagedAgentsAutoPolicy object`

              The server decides each tool call individually. From the tool, its input, and the session content so far, it judges whether the call is safe to execute or high-risk, then allows safe calls and denies high-risk ones. When the server cannot reach a judgment, the call evaluates to ask, or for some causes to deny, for example when the organization is out of credits or has reached a spend limit.

        - `BetaManagedAgentsReadToolConfig object`

          Configuration for the read tool.

          - `type: "read"`

          - `enabled: boolean`

          - `name: "read"`

          - `permission_policy: BetaManagedAgentsAlwaysAllowPolicy or BetaManagedAgentsAlwaysAskPolicy or BetaManagedAgentsAutoPolicy`

            Permission policy for tool execution.

            - `BetaManagedAgentsAlwaysAllowPolicy object`

              Tool calls are automatically approved without user confirmation.

            - `BetaManagedAgentsAlwaysAskPolicy object`

              Tool calls require user confirmation before execution.

            - `BetaManagedAgentsAutoPolicy object`

              The server decides each tool call individually. From the tool, its input, and the session content so far, it judges whether the call is safe to execute or high-risk, then allows safe calls and denies high-risk ones. When the server cannot reach a judgment, the call evaluates to ask, or for some causes to deny, for example when the organization is out of credits or has reached a spend limit.

        - `BetaManagedAgentsWriteToolConfig object`

          Configuration for the write tool.

          - `type: "write"`

          - `enabled: boolean`

          - `name: "write"`

          - `permission_policy: BetaManagedAgentsAlwaysAllowPolicy or BetaManagedAgentsAlwaysAskPolicy or BetaManagedAgentsAutoPolicy`

            Permission policy for tool execution.

            - `BetaManagedAgentsAlwaysAllowPolicy object`

              Tool calls are automatically approved without user confirmation.

            - `BetaManagedAgentsAlwaysAskPolicy object`

              Tool calls require user confirmation before execution.

            - `BetaManagedAgentsAutoPolicy object`

              The server decides each tool call individually. From the tool, its input, and the session content so far, it judges whether the call is safe to execute or high-risk, then allows safe calls and denies high-risk ones. When the server cannot reach a judgment, the call evaluates to ask, or for some causes to deny, for example when the organization is out of credits or has reached a spend limit.

        - `BetaManagedAgentsGlobToolConfig object`

          Configuration for the glob tool.

          - `type: "glob"`

          - `enabled: boolean`

          - `name: "glob"`

          - `permission_policy: BetaManagedAgentsAlwaysAllowPolicy or BetaManagedAgentsAlwaysAskPolicy or BetaManagedAgentsAutoPolicy`

            Permission policy for tool execution.

            - `BetaManagedAgentsAlwaysAllowPolicy object`

              Tool calls are automatically approved without user confirmation.

            - `BetaManagedAgentsAlwaysAskPolicy object`

              Tool calls require user confirmation before execution.

            - `BetaManagedAgentsAutoPolicy object`

              The server decides each tool call individually. From the tool, its input, and the session content so far, it judges whether the call is safe to execute or high-risk, then allows safe calls and denies high-risk ones. When the server cannot reach a judgment, the call evaluates to ask, or for some causes to deny, for example when the organization is out of credits or has reached a spend limit.

        - `BetaManagedAgentsGrepToolConfig object`

          Configuration for the grep tool.

          - `type: "grep"`

          - `enabled: boolean`

          - `name: "grep"`

          - `permission_policy: BetaManagedAgentsAlwaysAllowPolicy or BetaManagedAgentsAlwaysAskPolicy or BetaManagedAgentsAutoPolicy`

            Permission policy for tool execution.

            - `BetaManagedAgentsAlwaysAllowPolicy object`

              Tool calls are automatically approved without user confirmation.

            - `BetaManagedAgentsAlwaysAskPolicy object`

              Tool calls require user confirmation before execution.

            - `BetaManagedAgentsAutoPolicy object`

              The server decides each tool call individually. From the tool, its input, and the session content so far, it judges whether the call is safe to execute or high-risk, then allows safe calls and denies high-risk ones. When the server cannot reach a judgment, the call evaluates to ask, or for some causes to deny, for example when the organization is out of credits or has reached a spend limit.

        - `BetaManagedAgentsWebFetchToolConfig object`

          Configuration for the `web_fetch` tool.

          - `type: "web_fetch"`

          - `enabled: boolean`

          - `name: "web_fetch"`

          - `permission_policy: BetaManagedAgentsAlwaysAllowPolicy or BetaManagedAgentsAlwaysAskPolicy or BetaManagedAgentsAutoPolicy`

            Permission policy for tool execution.

            - `BetaManagedAgentsAlwaysAllowPolicy object`

              Tool calls are automatically approved without user confirmation.

            - `BetaManagedAgentsAlwaysAskPolicy object`

              Tool calls require user confirmation before execution.

            - `BetaManagedAgentsAutoPolicy object`

              The server decides each tool call individually. From the tool, its input, and the session content so far, it judges whether the call is safe to execute or high-risk, then allows safe calls and denies high-risk ones. When the server cannot reach a judgment, the call evaluates to ask, or for some causes to deny, for example when the organization is out of credits or has reached a spend limit.

          - `url_sources: BetaManagedAgentsWebFetchURLSources or null`

            Which sources contribute URLs the tool may fetch, always in the object form. Null when not set, which allows every source.

            - `client_tool_results: BetaManagedAgentsWebFetchURLSourceToolFilter or null`

              Which custom tools' results contribute URLs that may be fetched. Null when not set, which allows every custom tool's results.

              - `BetaManagedAgentsWebFetchURLSourceAll object`

                Every URL from this source may be fetched. This is the default.

                - `type: "all"`

              - `BetaManagedAgentsWebFetchURLSourceNone object`

                This source contributes no URLs that may be fetched.

                - `type: "none"`

              - `BetaManagedAgentsWebFetchURLSourceOnly object`

                Only the named tools' results contribute URLs that may be fetched.

                - `type: "only"`

                - `tools: array of BetaManagedAgentsWebFetchURLSourceToolReference`

                  The tools whose results contribute. Between 1 and 128 entries, each with a unique name. An empty list is rejected; use `none` to exclude every tool's results.

                  - `type: "tool_reference"`

                    Must be "tool_reference".

                  - `name: string`

                    Name of the tool. Matched exactly; the comparison is case-sensitive.

                    minLength: 1, maxLength: 128

              - `BetaManagedAgentsWebFetchURLSourceExcept object`

                Every tool's results contribute URLs that may be fetched, except the named tools' results.

                - `type: "except"`

                - `tools: array of BetaManagedAgentsWebFetchURLSourceToolReference`

                  The tools whose results do not contribute. Between 1 and 128 entries, each with a unique name. An empty list is rejected; use `all` to include every tool's results.

                  - `type: "tool_reference"`

                    Must be "tool_reference".

                  - `name: string`

                    Name of the tool. Matched exactly; the comparison is case-sensitive.

                    minLength: 1, maxLength: 128

            - `server_tool_results: BetaManagedAgentsWebFetchURLSourceToolFilter or null`

              Which of the `web_search` and `web_fetch` tools' results contribute URLs that may be fetched. Null when not set, which allows both.

            - `user_input: BetaManagedAgentsWebFetchURLSourceUserInput or null`

              Whether URLs in the text of user messages may be fetched. Null when not set, which allows them.

              - `BetaManagedAgentsWebFetchURLSourceAll object`

                Every URL from this source may be fetched. This is the default.

              - `BetaManagedAgentsWebFetchURLSourceNone object`

                This source contributes no URLs that may be fetched.

          - `allowed_domains: optional array of string`

          - `blocked_domains: optional array of string`

          - `max_content_tokens: optional number or null`

            format: int32

        - `BetaManagedAgentsWebSearchToolConfig object`

          Configuration for the `web_search` tool.

          - `type: "web_search"`

          - `enabled: boolean`

          - `name: "web_search"`

          - `permission_policy: BetaManagedAgentsAlwaysAllowPolicy or BetaManagedAgentsAlwaysAskPolicy or BetaManagedAgentsAutoPolicy`

            Permission policy for tool execution.

            - `BetaManagedAgentsAlwaysAllowPolicy object`

              Tool calls are automatically approved without user confirmation.

            - `BetaManagedAgentsAlwaysAskPolicy object`

              Tool calls require user confirmation before execution.

            - `BetaManagedAgentsAutoPolicy object`

              The server decides each tool call individually. From the tool, its input, and the session content so far, it judges whether the call is safe to execute or high-risk, then allows safe calls and denies high-risk ones. When the server cannot reach a judgment, the call evaluates to ask, or for some causes to deny, for example when the organization is out of credits or has reached a spend limit.

          - `allowed_domains: optional array of string`

          - `blocked_domains: optional array of string`

          - `user_location: optional BetaManagedAgentsUserLocation or null`

            Approximate user location for search result localization.

            - `type: "approximate"`

              Location precision. Only "approximate" is supported.

            - `city: optional string or null`

              City name.

              minLength: 1, maxLength: 255

            - `country: optional string or null`

              Two-letter ISO 3166-1 country code, uppercase.

              pattern: ^[A-Z]{2}$

            - `region: optional string or null`

              Region or state name.

              minLength: 1, maxLength: 255

            - `timezone: optional string or null`

              IANA timezone identifier, e.g. "America/Los_Angeles".

              minLength: 1, maxLength: 255

      - `default_config: BetaManagedAgentsAgentToolsetDefaultConfig`

        Resolved default configuration for agent tools.

        - `enabled: boolean`

        - `permission_policy: BetaManagedAgentsAlwaysAllowPolicy or BetaManagedAgentsAlwaysAskPolicy or BetaManagedAgentsAutoPolicy`

          Permission policy for tool execution.

          - `BetaManagedAgentsAlwaysAllowPolicy object`

            Tool calls are automatically approved without user confirmation.

          - `BetaManagedAgentsAlwaysAskPolicy object`

            Tool calls require user confirmation before execution.

          - `BetaManagedAgentsAutoPolicy object`

            The server decides each tool call individually. From the tool, its input, and the session content so far, it judges whether the call is safe to execute or high-risk, then allows safe calls and denies high-risk ones. When the server cannot reach a judgment, the call evaluates to ask, or for some causes to deny, for example when the organization is out of credits or has reached a spend limit.

    - `BetaManagedAgentsMCPToolset object`

      - `type: "mcp_toolset"`

      - `configs: array of BetaManagedAgentsMCPToolConfig`

        - `enabled: boolean`

        - `name: string`

        - `permission_policy: BetaManagedAgentsAlwaysAllowPolicy or BetaManagedAgentsAlwaysAskPolicy or BetaManagedAgentsAutoPolicy`

          Permission policy for tool execution.

          - `BetaManagedAgentsAlwaysAllowPolicy object`

            Tool calls are automatically approved without user confirmation.

          - `BetaManagedAgentsAlwaysAskPolicy object`

            Tool calls require user confirmation before execution.

          - `BetaManagedAgentsAutoPolicy object`

            The server decides each tool call individually. From the tool, its input, and the session content so far, it judges whether the call is safe to execute or high-risk, then allows safe calls and denies high-risk ones. When the server cannot reach a judgment, the call evaluates to ask, or for some causes to deny, for example when the organization is out of credits or has reached a spend limit.

      - `default_config: BetaManagedAgentsMCPToolsetDefaultConfig`

        Resolved default configuration for all tools from an MCP server.

        - `enabled: boolean`

        - `permission_policy: BetaManagedAgentsAlwaysAllowPolicy or BetaManagedAgentsAlwaysAskPolicy or BetaManagedAgentsAutoPolicy`

          Permission policy for tool execution.

          - `BetaManagedAgentsAlwaysAllowPolicy object`

            Tool calls are automatically approved without user confirmation.

          - `BetaManagedAgentsAlwaysAskPolicy object`

            Tool calls require user confirmation before execution.

          - `BetaManagedAgentsAutoPolicy object`

            The server decides each tool call individually. From the tool, its input, and the session content so far, it judges whether the call is safe to execute or high-risk, then allows safe calls and denies high-risk ones. When the server cannot reach a judgment, the call evaluates to ask, or for some causes to deny, for example when the organization is out of credits or has reached a spend limit.

      - `mcp_server_name: string`

    - `BetaManagedAgentsCustomTool object`

      A custom tool as returned in API responses.

      - `type: "custom"`

      - `description: string`

      - `input_schema: BetaManagedAgentsCustomToolInputSchema`

        JSON Schema for custom tool input parameters.

        - `type: "object"`

        - `properties: optional map[unknown] or null`

        - `required: optional array of string or null`

      - `name: string`

      - `permission_policy: optional BetaManagedAgentsAlwaysAllowPolicy or BetaManagedAgentsAlwaysAskPolicy or BetaManagedAgentsAutoPolicy`

        Permission policy for this tool. Can be absent when none was set; an absent policy means `always_allow`.

        - `BetaManagedAgentsAlwaysAllowPolicy object`

          Tool calls are automatically approved without user confirmation.

        - `BetaManagedAgentsAlwaysAskPolicy object`

          Tool calls require user confirmation before execution.

        - `BetaManagedAgentsAutoPolicy object`

          The server decides each tool call individually. From the tool, its input, and the session content so far, it judges whether the call is safe to execute or high-risk, then allows safe calls and denies high-risk ones. When the server cannot reach a judgment, the call evaluates to ask, or for some causes to deny, for example when the organization is out of credits or has reached a spend limit.

    - `BetaManagedAgentsMemoryToolset20261030 object`

      The memory toolset of an agent, with every default filled in.

      - `type: "memory_toolset_20261030"`

      - `configs: array of BetaManagedAgentsMemoryToolConfig`

        The entries sent in the request, in request order. Empty if the request sent none.

        - `type: BetaManagedAgentsMemoryToolName`

          The same value as `name`.

          - `"memory_list"`

          - `"memory_read"`

          - `"memory_search"`

          - `"memory_write"`

          - `"memory_str_replace"`

          - `"memory_append"`

          - `"memory_delete"`

        - `enabled: boolean`

        - `name: BetaManagedAgentsMemoryToolName`

          Memory tool identifier. `memory_list`, `memory_read`, and `memory_search` are read tools. `memory_write`, `memory_str_replace`, `memory_append`, and `memory_delete` are write tools.

        - `permission_policy: BetaManagedAgentsAlwaysAllowPolicy or BetaManagedAgentsAlwaysAskPolicy or BetaManagedAgentsAutoPolicy`

          Permission policy for tool execution.

          - `BetaManagedAgentsAlwaysAllowPolicy object`

            Tool calls are automatically approved without user confirmation.

          - `BetaManagedAgentsAlwaysAskPolicy object`

            Tool calls require user confirmation before execution.

          - `BetaManagedAgentsAutoPolicy object`

            The server decides each tool call individually. From the tool, its input, and the session content so far, it judges whether the call is safe to execute or high-risk, then allows safe calls and denies high-risk ones. When the server cannot reach a judgment, the call evaluates to ask, or for some causes to deny, for example when the organization is out of credits or has reached a spend limit.

      - `default_config: BetaManagedAgentsAgentToolsetDefaultConfig`

        Resolved default configuration for agent tools.

  - `updated_at: string`

    When this version was written.

    format: date-time

  - `version: number`

    The agent's current version. Starts at 1 and increments when an update changes the agent.

    format: int32

  - `execution_identity: optional BetaManagedAgentsBedrockExecutionIdentity or null`

    The IAM role that a session of this agent can take when its create-session request names no role, as an object: `{"type": "aws_role", "role_arn": "<role ARN>"}`. See the description of `execution_identity` on create session. This field does not limit which roles the agent's sessions can take: a create-session request can name another role. It is also not the execution role of the session's sandbox. Null only for an agent stored with no role, which no request can create.

    - `BetaManagedAgentsAWSRoleExecutionIdentity object`

      An AWS IAM role principal as returned in API responses.

      - `type: "aws_role"`

      - `role_arn: string`

        The IAM role's ARN.
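
The four filter types that `client_tool_results` and `server_tool_results` accept under `url_sources` can be easier to compare as code. This is a minimal sketch of the rules described above, not the server's implementation. The helper `filter_allows`, its exit codes, and the tool name `lookup_docs` are hypothetical.

```bash
# Hypothetical helper: exits 0 if results from TOOL may contribute URLs,
# 1 if they may not, and 2 if the filter is invalid.
# Usage: filter_allows FILTER_TYPE TOOL [LISTED_NAME...]
filter_allows() {
  local type=$1 tool=$2 name listed=false
  shift 2

  case $type in
    all | null) return 0 ;; # an unset (null) filter allows every tool
    none) return 1 ;;
    only | except) ;;
    *) return 2 ;;
  esac

  # "only" and "except" need between 1 and 128 names.
  if (($# < 1 || $# > 128)); then
    return 2
  fi

  # Names are matched exactly, so case matters.
  for name in "$@"; do
    if [[ $name == "$tool" ]]; then
      listed=true
    fi
  done

  if [[ $type == only ]]; then
    [[ $listed == true ]]
  else
    [[ $listed == false ]]
  fi
}

# lookup_docs is a hypothetical custom tool name.
filter_allows only lookup_docs lookup_docs && echo allowed # prints "allowed"
filter_allows only Lookup_Docs lookup_docs || echo blocked # prints "blocked"
```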

### Example

```bash
curl "https://bedrock.$AWS_REGION.amazonaws.com/anthropic/v1/agents/$AGENT_ID" \
    -H 'Content-Type: application/json' \
    -H 'anthropic-version: 2026-10-21' \
    -H 'anthropic-beta: managed-agents-2026-04-01' \
    --aws-sigv4 "aws:amz:$AWS_REGION:bedrock" \
    --user "$AWS_ACCESS_KEY_ID:$AWS_SECRET_ACCESS_KEY" \
    -H "x-amz-security-token: $AWS_SESSION_TOKEN" \
    -d '{
          "system": "You are a general-purpose agent that can research, write code, run commands, and use connected tools to complete the user'\''s task end to end.",
          "version": 1
        }'
```
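
In a script, the same request could be wrapped so that the body comes from standard input, which avoids escaping apostrophes in the prompt. This sketch reuses the URL and headers above. The helper `update_agent` is hypothetical, and it assumes the session token header is needed only with temporary AWS credentials.

```bash
# Hypothetical helper: POSTs the JSON body read from stdin to the agent's URL.
update_agent() {
  local agent_id=$1
  local token_args=()

  # Assumption: send the token header only for temporary credentials.
  if [[ -n ${AWS_SESSION_TOKEN:-} ]]; then
    token_args=(-H "x-amz-security-token: $AWS_SESSION_TOKEN")
  fi

  curl "https://bedrock.$AWS_REGION.amazonaws.com/anthropic/v1/agents/$agent_id" \
      -H 'Content-Type: application/json' \
      -H 'anthropic-version: 2026-10-21' \
      -H 'anthropic-beta: managed-agents-2026-04-01' \
      --aws-sigv4 "aws:amz:$AWS_REGION:bedrock" \
      --user "$AWS_ACCESS_KEY_ID:$AWS_SECRET_ACCESS_KEY" \
      "${token_args[@]}" \
      -d @-
}

# Usage (a quoted heredoc leaves apostrophes and $ untouched):
#   update_agent "$AGENT_ID" <<'EOF'
#   {"system": "Complete the user's task end to end.", "version": 1}
#   EOF
```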

#### Response (200)

```json
{
  "id": "agent_011CZkYpogX7uDKUyvBTophP",
  "archived_at": null,
  "created_at": "2026-03-15T10:00:00Z",
  "created_by": {
    "arn": "arn:aws:iam::111122223333:role/ExampleRole",
    "role_id": "AROAEXAMPLEID",
    "type": "role_actor"
  },
  "description": "A general-purpose starter agent.",
  "mcp_servers": [
    {
      "gateway_arn": "arn:aws:bedrock-agentcore:us-east-1:111122223333:gateway/example-gateway-a1b2c3d4e5",
      "name": "example-mcp",
      "type": "aws_agentcore_gateway"
    }
  ],
  "metadata": {
    "foo": "bar"
  },
  "model": {
    "id": "us.anthropic.claude-sonnet-5-5",
    "effort": {
      "type": "low"
    },
    "inference_geo": "inference_geo",
    "speed": "standard"
  },
  "multiagent": null,
  "name": "My First Agent",
  "resource_arn": null,
  "skills": [
    {
      "path": "/workspace/skills",
      "type": "sandbox_path"
    }
  ],
  "system": "You are a general-purpose agent that can research, write code, run commands, and use connected tools to complete the user's task end to end.",
  "tools": [
    {
      "configs": [],
      "default_config": {
        "enabled": true,
        "permission_policy": {
          "type": "always_ask"
        }
      },
      "type": "agent_toolset_20260401"
    },
    {
      "configs": [],
      "default_config": {
        "enabled": true,
        "permission_policy": {
          "type": "always_ask"
        }
      },
      "mcp_server_name": "example-mcp",
      "type": "mcp_toolset"
    }
  ],
  "type": "agent",
  "updated_at": "2026-03-15T10:00:00Z",
  "version": 1,
  "execution_identity": {
    "role_arn": "arn:aws:iam::111122223333:role/ExampleAgentRole",
    "type": "aws_role"
  }
}
```
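
One way to review the returned `tools` array is to print the policy each entry carries. This is a sketch that assumes `jq` is installed; the helper `tool_policies` is hypothetical. It reports each toolset's `default_config` policy, ignores per-tool entries in `configs`, and treats a custom tool with no policy as `always_allow`.

```bash
# Hypothetical helper: reads an agent object on stdin and prints one
# "label: policy" line per entry in tools. Assumes jq is installed.
tool_policies() {
  jq -r '
    .tools[]
    | if .type == "custom"
      then "\(.name): \(.permission_policy.type // "always_allow")"
      else "\(.mcp_server_name // .type): \(.default_config.permission_policy.type)"
      end
  '
}

# Usage: pipe the response body in, for example from a hypothetical file:
#   tool_policies < agent.json
```

For the response above, this prints `agent_toolset_20260401: always_ask` and `example-mcp: always_ask`.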

## Archive Agent

**POST** `/anthropic/v1/agents/{agent_id}/archive`

Archive Agent

### Path parameters

- `agent_id: string`

  Unique identifier of the agent to archive.
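
A script can catch a mistyped ID before sending the request. This minimal sketch assumes that `agent_id` follows the pattern documented for the returned `id` field; the helper `is_agent_id` is hypothetical.

```bash
# Hypothetical helper: exits 0 if the argument looks like an agent ID.
# Assumption: agent_id follows the pattern of the returned id field.
is_agent_id() {
  local LC_ALL=C # compare character ranges by byte value
  local pattern='^agent_(local_)?01[1-9A-HJ-NP-Za-km-z]{22}$'
  [[ $1 =~ $pattern ]]
}

is_agent_id agent_011CZkYpogX7uDKUyvBTophP && echo valid # prints "valid"
```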

### Headers

- `"anthropic-version": optional string`

  The version of the Claude API you want to use.

  Read more about versioning and our version history [here](https://platform.claude.com/docs/en/api/versioning?sdk=http).

- `"anthropic-beta": optional array of AnthropicBeta`

  This endpoint is in beta: requests must send `managed-agents-2026-04-01` in this header.

  - `string`

  - `"computer-use-2024-10-22"`

  - `"computer-use-2025-01-24"`

  - `"output-128k-2025-02-19"`

  - `"mcp-client-2025-04-04"`

  - `"mcp-client-2025-11-20"`

  - `"dev-full-thinking-2025-05-14"`

  - `"interleaved-thinking-2025-05-14"`

  - `"code-execution-2025-05-22"`

  - `"context-1m-2025-08-07"`

  - `"context-management-2025-06-27"`

  - `"model-context-window-exceeded-2025-08-26"`

  - `"fast-mode-2026-02-01"`

  - `"output-300k-2026-03-24"`

  - `"user-profiles-2026-03-24"`

  - `"user-profiles-2026-08-18"`

  - `"user-profiles-2026-09-04"`

  - `"advisor-tool-2026-03-01"`

  - `"managed-agents-2026-04-01"`

  - `"dreaming-2026-04-21"`

  - `"thinking-token-count-2026-05-13"`

  - `"server-side-fallback-2026-06-01"`

  - `"server-side-fallback-2026-07-01"`

  - `"fallback-credit-2026-06-01"`

  - `"fallback-credit-2026-07-01"`

  - `"agent-memory-2026-07-22"`

  - `"mid-conversation-tool-changes-2026-07-01"`

  - `"compact-2026-01-12"`

  - `"computer-use-2025-11-24"`

  - `"mcp-tunnels-2026-06-22"`

  - `"structured-outputs-2025-11-13"`

  - `"task-budgets-2026-03-13"`

  - `"thinking-display-updates-2026-08-18"`

  - `"mid-conversation-output-config-2026-07-01"`

  - `"thinking-binding-controls-2026-08-01"`

  - `"mid-conversation-system-clear-at-2026-08-21"`

  - `"compact-2026-09-04"`

  - `"inline-tools-2026-09-15"`

  - `"mcp-client-2026-09-15"`

  - `"ce-plugins-2026-09-01"`

  - `"spend-limit-reads-2026-09-26"`

  - `"telemetry-destinations-2026-08-11"`

  - `"webhooks-2026-10-07"`

  - `"admin-user-sign-out-2026-10-08"`

  - `"message-threads-2026-08-12"`

  - `"analytics-usage-cost-2026-08-24"`

  - `"experimental-claude-tag-2026-10-21"`

  - `"admin-ip-allowlist-2026-10-22"`

  - `"ce-claude-code-managed-settings-2026-10-06"`

  - `"ce-connectors-2026-09-16"`

  - `"ce-project-tags-2026-10-09"`

  - `"efs-2026-10-01"`

  - `"google-managed-data-controls-2026-09-01"`

  - `"mcp-client-2026-11-21"`

  - `"platform-efs-attestation-2026-11-05"`

  - `"resumption-2026-10-08"`

  - `"thinking-display-titles-2026-12-01"`

  - `"user-profiles-billing-2026-10-01"`
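
The path parameter and headers above could be combined as in this sketch, which reuses the host, version, and signing options from the previous curl example. The helpers `beta_header` and `archive_agent` are hypothetical, and sending several betas as one comma-separated value is an assumption.

```bash
# Hypothetical helper: always includes the required beta, then any extras.
# Assumption: multiple betas are sent as one comma-separated header value.
beta_header() {
  local betas=(managed-agents-2026-04-01 "$@")
  local IFS=,
  echo "anthropic-beta: ${betas[*]}"
}

# Hypothetical helper: sends a POST with no body to the archive endpoint.
# Usage: archive_agent AGENT_ID [EXTRA_BETA...]
archive_agent() {
  local agent_id=$1
  shift

  curl -X POST "https://bedrock.$AWS_REGION.amazonaws.com/anthropic/v1/agents/$agent_id/archive" \
      -H 'anthropic-version: 2026-10-21' \
      -H "$(beta_header "$@")" \
      --aws-sigv4 "aws:amz:$AWS_REGION:bedrock" \
      --user "$AWS_ACCESS_KEY_ID:$AWS_SECRET_ACCESS_KEY" \
      -H "x-amz-security-token: $AWS_SESSION_TOKEN"
}

beta_header # prints "anthropic-beta: managed-agents-2026-04-01"
```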

### Returns

- `BetaManagedAgentsBedrockAgent object`

  A Managed Agents `agent` on Amazon Bedrock.

  - `type: "agent"`

  - `id: string`

    Unique identifier of the agent.

    pattern: ^agent_(local_)?01[1-9A-HJ-NP-Za-km-z]{22}$

  - `archived_at: string or null`

    When the agent was archived. Null if not archived.

    format: date-time

  - `created_at: string`

    When version 1 was created. The same on every version.

    format: date-time

  - `created_by: BetaManagedAgentsCallerIdentity or null`

    The caller that created the agent. The same on every version. Null when no creator was recorded.

    - `BetaManagedAgentsPersonActor object`

      A person who signed in through an identity provider.

      - `type: "person_actor"`

      - `issuer: string`

        The person's identity provider.

        maxLength: 512

      - `subject: string`

        The person's subject at that identity provider.

        maxLength: 1024

    - `BetaManagedAgentsRoleActor object`

      An IAM role.

      - `type: "role_actor"`

      - `arn: string`

        The IAM role's ARN.

        maxLength: 768

      - `role_id: string`

        The IAM role's unique ID.

        maxLength: 128

    - `BetaManagedAgentsIAMUserActor object`

      An IAM user.

      - `type: "iam_user_actor"`

      - `arn: string`

        The IAM user's ARN at the time of the request. Renaming the user changes its ARN but not its ID.

        maxLength: 768

      - `iam_user_id: string`

        The IAM user's unique ID.

        maxLength: 128

    - `BetaManagedAgentsRootUserActor object`

      The root user of an AWS account.

      - `type: "root_user_actor"`

      - `arn: string`

        The root user's ARN.

        maxLength: 768

  - `description: string or null`

    Description of what the agent does. Null until set.

  - `mcp_servers: array of BetaManagedAgentsGatewayMCPServer`

    MCP servers the agent connects to.

    - `BetaManagedAgentsAWSAgentCoreGatewayMCPServer object`

      An MCP server connection through an Amazon Bedrock AgentCore gateway, as returned in API responses.

      - `type: "aws_agentcore_gateway"`

      - `gateway_arn: string`

        ARN of the gateway.

      - `name: string`

        Unique name of this server, referenced by `mcp_toolset` configurations.

  - `metadata: map[string]`

    Arbitrary key-value metadata.

  - `model: BetaManagedAgentsModelConfig`

    Model the agent uses.

    - `id: BetaManagedAgentsModel`

      The model that will power your agent.

      See [models](https://docs.anthropic.com/en/docs/models-overview) for additional details and options.

      - `"claude-opus-5-6"`

        Powerful intelligence for coding, knowledge work, and long-running agents

      - `"claude-sonnet-5-6"`

        Efficient model for coding and agents

      - `"claude-fable-5-2"`

        Built for the most ambitious work in coding, enterprise workflows, and the sciences

      - `"claude-haiku-5-5"`

        Fastest model for high-volume, real-time tasks

      - `"claude-sonnet-5-5"`

        Efficient model for coding and agents

      - `"claude-opus-5-5"`

        Powerful intelligence for coding, knowledge work, and long-running agents

      - `"claude-fable-5-1"`

        Frontier intelligence for ambitious tasks across coding, scientific discovery, and enterprise workflows

      - `"claude-sonnet-5"`

        Efficient model for coding and agents

      - `"claude-fable-5"`

        Next generation of intelligence for the hardest knowledge work and coding problems

      - `"claude-opus-5"`

        Powerful intelligence for long-running agents and coding

      - `"claude-opus-4-8"`

        Powerful intelligence for long-running agents and coding

      - `"claude-opus-4-7"`

        Powerful intelligence for long-running agents and coding

      - `"claude-opus-4-6"`

        Powerful intelligence for long-running agents and coding

      - `"claude-sonnet-4-6"`

        Best combination of speed and intelligence

      - `"claude-haiku-4-5"`

      - `"claude-haiku-4-5-20251001"`

      - `"claude-opus-4-5"`

        **Deprecated**: Will reach end-of-life on January 22, 2027. Please migrate to claude-opus-5-5. Visit https://docs.anthropic.com/en/docs/resources/model-deprecations for more information.

        Powerful intelligence for long-running agents and coding

      - `"claude-opus-4-5-20251101"`

        **Deprecated**: Will reach end-of-life on January 22, 2027. Please migrate to claude-opus-5-5. Visit https://docs.anthropic.com/en/docs/resources/model-deprecations for more information.

        Powerful intelligence for long-running agents and coding

      - `string`

    - `effort: optional BetaManagedAgentsEffortLow or BetaManagedAgentsEffortMedium or BetaManagedAgentsEffortHigh or 2 more`

      How hard Claude works on each inference call. One of `low`, `medium`, `high`, `xhigh`, or `max`. Always present; when not supplied, it resolves to the per-model default at save time.

      - `BetaManagedAgentsEffortLow object`

        Low effort. Favors latency over reasoning depth.

        - `type: "low"`

      - `BetaManagedAgentsEffortMedium object`

        Medium effort. Balances latency and reasoning depth.

        - `type: "medium"`

      - `BetaManagedAgentsEffortHigh object`

        High effort. Favors reasoning depth.

        - `type: "high"`

      - `BetaManagedAgentsEffortXHigh object`

        Extra-high effort. Not all models accept this level.

        - `type: "xhigh"`

      - `BetaManagedAgentsEffortMax object`

        Maximum effort. Favors reasoning depth over latency.

        - `type: "max"`

    - `inference_geo: optional string`

      Geographic region for model inference. When unset, requests fall back to the workspace's `default_inference_geo`.

    - `speed: optional "standard" or "fast"`

      Inference speed mode. `fast` provides significantly faster output token generation at premium pricing. Defaults to `standard`. Not all models support `fast`; invalid combinations are rejected at create time.

      - `"standard"`

      - `"fast"`

  - `multiagent: BetaManagedAgentsBedrockMultiagent or null`

    Multiagent orchestration configuration. Null when the agent is single-threaded.

    - `BetaManagedAgentsBedrockMultiagentCoordinator object`

      Resolved coordinator topology with a concrete agent roster.

      - `type: "coordinator"`

      - `agents: array of BetaManagedAgentsBedrockMultiagentRosterEntry`

        Agents the coordinator may spawn as session threads, each resolved to a specific version.

        - `BetaManagedAgentsAgentReference object`

          A resolved agent reference with a concrete version.

          - `type: "agent"`

          - `id: string`

          - `version: number`

            format: int32

  - `name: string`

    Human-readable name of the agent.

  - `resource_arn: string or null`

    ARN of the agent itself, not of an IAM role. It never changes. Null for an agent that was created without one.

    maxLength: 512

  - `skills: array of BetaManagedAgentsSandboxSkill`

    Folders of skills available to the agent.

    - `BetaManagedAgentsSandboxPathSkill object`

      A folder in the session's sandbox that contains skills, as returned in API responses.

      - `type: "sandbox_path"`

      - `path: string`

        Absolute path of the folder.

    - `BetaManagedAgentsS3MountSkill object`

      An S3 folder that contains skills, as returned in API responses.

      - `type: "s3_mount"`

      - `mount_path: string`

        Where the folder is mounted in the sandbox.

      - `region: string`

        AWS Region of the bucket.

      - `s3_uri: string`

        The S3 folder, with exactly one trailing `/`. `{session_id}` is returned as written, without substitution.

  - `system: string or null`

    System prompt. Null until set.

  - `tools: array of BetaManagedAgentsBedrockAgentTool`

    Tool configurations available to the agent, with every default filled in.

    - `BetaManagedAgentsAgentToolset20260401 object`

      - `type: "agent_toolset_20260401"`

      - `configs: array of BetaManagedAgentsAgentToolConfig`

        - `BetaManagedAgentsBashToolConfig object`

          Configuration for the bash tool.

          - `type: "bash"`

          - `enabled: boolean`

          - `name: "bash"`

          - `permission_policy: BetaManagedAgentsAlwaysAllowPolicy or BetaManagedAgentsAlwaysAskPolicy or BetaManagedAgentsAutoPolicy`

            Permission policy for tool execution.

            - `BetaManagedAgentsAlwaysAllowPolicy object`

              Tool calls are automatically approved without user confirmation.

              - `type: "always_allow"`

            - `BetaManagedAgentsAlwaysAskPolicy object`

              Tool calls require user confirmation before execution.

              - `type: "always_ask"`

            - `BetaManagedAgentsAutoPolicy object`

              The server decides each tool call individually. From the tool, its input, and the session content so far, it judges whether the call is safe to execute or high-risk: a safe call evaluates to allow, and a high-risk call evaluates to deny. If the server cannot reach a judgment, the call evaluates to ask, or to deny for some causes, such as when the organization is out of credits or has reached a spend limit.

              - `type: "auto"`

        - `BetaManagedAgentsEditToolConfig object`

          Configuration for the edit tool.

          - `type: "edit"`

          - `enabled: boolean`

          - `name: "edit"`

          - `permission_policy: BetaManagedAgentsAlwaysAllowPolicy or BetaManagedAgentsAlwaysAskPolicy or BetaManagedAgentsAutoPolicy`

            Permission policy for tool execution.

            - `BetaManagedAgentsAlwaysAllowPolicy object`

              Tool calls are automatically approved without user confirmation.

            - `BetaManagedAgentsAlwaysAskPolicy object`

              Tool calls require user confirmation before execution.

            - `BetaManagedAgentsAutoPolicy object`

              The server decides each tool call individually. From the tool, its input, and the session content so far, it judges whether the call is safe to execute or high-risk: a safe call evaluates to allow, and a high-risk call evaluates to deny. If the server cannot reach a judgment, the call evaluates to ask, or to deny for some causes, such as when the organization is out of credits or has reached a spend limit.

        - `BetaManagedAgentsReadToolConfig object`

          Configuration for the read tool.

          - `type: "read"`

          - `enabled: boolean`

          - `name: "read"`

          - `permission_policy: BetaManagedAgentsAlwaysAllowPolicy or BetaManagedAgentsAlwaysAskPolicy or BetaManagedAgentsAutoPolicy`

            Permission policy for tool execution.

            - `BetaManagedAgentsAlwaysAllowPolicy object`

              Tool calls are automatically approved without user confirmation.

            - `BetaManagedAgentsAlwaysAskPolicy object`

              Tool calls require user confirmation before execution.

            - `BetaManagedAgentsAutoPolicy object`

              The server decides each tool call individually. From the tool, its input, and the session content so far, it judges whether the call is safe to execute or high-risk: a safe call evaluates to allow, and a high-risk call evaluates to deny. If the server cannot reach a judgment, the call evaluates to ask, or to deny for some causes, such as when the organization is out of credits or has reached a spend limit.

        - `BetaManagedAgentsWriteToolConfig object`

          Configuration for the write tool.

          - `type: "write"`

          - `enabled: boolean`

          - `name: "write"`

          - `permission_policy: BetaManagedAgentsAlwaysAllowPolicy or BetaManagedAgentsAlwaysAskPolicy or BetaManagedAgentsAutoPolicy`

            Permission policy for tool execution.

            - `BetaManagedAgentsAlwaysAllowPolicy object`

              Tool calls are automatically approved without user confirmation.

            - `BetaManagedAgentsAlwaysAskPolicy object`

              Tool calls require user confirmation before execution.

            - `BetaManagedAgentsAutoPolicy object`

              The server decides each tool call individually. From the tool, its input, and the session content so far, it judges whether the call is safe to execute or high-risk: a safe call evaluates to allow, and a high-risk call evaluates to deny. If the server cannot reach a judgment, the call evaluates to ask, or to deny for some causes, such as when the organization is out of credits or has reached a spend limit.

        - `BetaManagedAgentsGlobToolConfig object`

          Configuration for the glob tool.

          - `type: "glob"`

          - `enabled: boolean`

          - `name: "glob"`

          - `permission_policy: BetaManagedAgentsAlwaysAllowPolicy or BetaManagedAgentsAlwaysAskPolicy or BetaManagedAgentsAutoPolicy`

            Permission policy for tool execution.

            - `BetaManagedAgentsAlwaysAllowPolicy object`

              Tool calls are automatically approved without user confirmation.

            - `BetaManagedAgentsAlwaysAskPolicy object`

              Tool calls require user confirmation before execution.

            - `BetaManagedAgentsAutoPolicy object`

              The server decides each tool call individually. From the tool, its input, and the session content so far, it judges whether the call is safe to execute or high-risk: a safe call evaluates to allow, and a high-risk call evaluates to deny. If the server cannot reach a judgment, the call evaluates to ask, or to deny for some causes, such as when the organization is out of credits or has reached a spend limit.

        - `BetaManagedAgentsGrepToolConfig object`

          Configuration for the grep tool.

          - `type: "grep"`

          - `enabled: boolean`

          - `name: "grep"`

          - `permission_policy: BetaManagedAgentsAlwaysAllowPolicy or BetaManagedAgentsAlwaysAskPolicy or BetaManagedAgentsAutoPolicy`

            Permission policy for tool execution.

            - `BetaManagedAgentsAlwaysAllowPolicy object`

              Tool calls are automatically approved without user confirmation.

            - `BetaManagedAgentsAlwaysAskPolicy object`

              Tool calls require user confirmation before execution.

            - `BetaManagedAgentsAutoPolicy object`

              The server decides each tool call individually. From the tool, its input, and the session content so far, it judges whether the call is safe to execute or high-risk: a safe call evaluates to allow, and a high-risk call evaluates to deny. If the server cannot reach a judgment, the call evaluates to ask, or to deny for some causes, such as when the organization is out of credits or has reached a spend limit.

        - `BetaManagedAgentsWebFetchToolConfig object`

          Configuration for the `web_fetch` tool.

          - `type: "web_fetch"`

          - `enabled: boolean`

          - `name: "web_fetch"`

          - `permission_policy: BetaManagedAgentsAlwaysAllowPolicy or BetaManagedAgentsAlwaysAskPolicy or BetaManagedAgentsAutoPolicy`

            Permission policy for tool execution.

            - `BetaManagedAgentsAlwaysAllowPolicy object`

              Tool calls are automatically approved without user confirmation.

            - `BetaManagedAgentsAlwaysAskPolicy object`

              Tool calls require user confirmation before execution.

            - `BetaManagedAgentsAutoPolicy object`

              The server decides each tool call individually. From the tool, its input, and the session content so far, it judges whether the call is safe to execute or high-risk: a safe call evaluates to allow, and a high-risk call evaluates to deny. If the server cannot reach a judgment, the call evaluates to ask, or to deny for some causes, such as when the organization is out of credits or has reached a spend limit.

          - `url_sources: BetaManagedAgentsWebFetchURLSources or null`

            Which sources contribute URLs the tool may fetch, always in the object form. Null when not set, which allows every source.

            - `client_tool_results: BetaManagedAgentsWebFetchURLSourceToolFilter or null`

              Which custom tools' results contribute URLs that may be fetched. Null when not set, which allows every custom tool's results.

              - `BetaManagedAgentsWebFetchURLSourceAll object`

                Every URL from this source may be fetched. This is the default.

                - `type: "all"`

              - `BetaManagedAgentsWebFetchURLSourceNone object`

                This source contributes no URLs that may be fetched.

                - `type: "none"`

              - `BetaManagedAgentsWebFetchURLSourceOnly object`

                Only the named tools' results contribute URLs that may be fetched.

                - `type: "only"`

                - `tools: array of BetaManagedAgentsWebFetchURLSourceToolReference`

                  The tools whose results contribute. Between 1 and 128 entries, each with a different name. An empty list is rejected; to exclude every tool's results, use type `"none"` instead.

                  - `type: "tool_reference"`

                    Must be "tool_reference".

                  - `name: string`

                    Name of the tool. Matching is exact and case-sensitive.

                    minLength: 1, maxLength: 128

              - `BetaManagedAgentsWebFetchURLSourceExcept object`

                Every tool's results contribute URLs that may be fetched, except the named tools' results.

                - `type: "except"`

                - `tools: array of BetaManagedAgentsWebFetchURLSourceToolReference`

                  The tools whose results do not contribute. Between 1 and 128 entries, each with a different name. An empty list is rejected; to include every tool's results, use type `"all"` instead.

                  - `type: "tool_reference"`

                    Must be "tool_reference".

                  - `name: string`

                    Name of the tool. Matching is exact and case-sensitive.

                    minLength: 1, maxLength: 128

            - `server_tool_results: BetaManagedAgentsWebFetchURLSourceToolFilter or null`

              Which of the `web_search` and `web_fetch` tools' results contribute URLs that may be fetched. Null when not set, which allows both.

            - `user_input: BetaManagedAgentsWebFetchURLSourceUserInput or null`

              Whether URLs in the text of user messages may be fetched. Null when not set, which allows them.

              - `BetaManagedAgentsWebFetchURLSourceAll object`

                Every URL from this source may be fetched. This is the default.

              - `BetaManagedAgentsWebFetchURLSourceNone object`

                This source contributes no URLs that may be fetched.

          - `allowed_domains: optional array of string`

          - `blocked_domains: optional array of string`

          - `max_content_tokens: optional number or null`

            format: int32

        - `BetaManagedAgentsWebSearchToolConfig object`

          Configuration for the `web_search` tool.

          - `type: "web_search"`

          - `enabled: boolean`

          - `name: "web_search"`

          - `permission_policy: BetaManagedAgentsAlwaysAllowPolicy or BetaManagedAgentsAlwaysAskPolicy or BetaManagedAgentsAutoPolicy`

            Permission policy for tool execution.

            - `BetaManagedAgentsAlwaysAllowPolicy object`

              Tool calls are automatically approved without user confirmation.

            - `BetaManagedAgentsAlwaysAskPolicy object`

              Tool calls require user confirmation before execution.

            - `BetaManagedAgentsAutoPolicy object`

              The server decides each tool call individually. From the tool, its input, and the session content so far, it judges whether the call is safe to execute or high-risk: a safe call evaluates to allow, and a high-risk call evaluates to deny. If the server cannot reach a judgment, the call evaluates to ask, or to deny for some causes, such as when the organization is out of credits or has reached a spend limit.

          - `allowed_domains: optional array of string`

          - `blocked_domains: optional array of string`

          - `user_location: optional BetaManagedAgentsUserLocation or null`

            Approximate user location for search result localization.

            - `type: "approximate"`

              Location precision. Only "approximate" is supported.

            - `city: optional string or null`

              City name.

              minLength: 1, maxLength: 255

            - `country: optional string or null`

              Two-letter ISO 3166-1 country code, uppercase.

              pattern: ^[A-Z]{2}$

            - `region: optional string or null`

              Region or state name.

              minLength: 1, maxLength: 255

            - `timezone: optional string or null`

              IANA timezone identifier, e.g. "America/Los_Angeles".

              minLength: 1, maxLength: 255

      - `default_config: BetaManagedAgentsAgentToolsetDefaultConfig`

        Resolved default configuration for agent tools.

        - `enabled: boolean`

        - `permission_policy: BetaManagedAgentsAlwaysAllowPolicy or BetaManagedAgentsAlwaysAskPolicy or BetaManagedAgentsAutoPolicy`

          Permission policy for tool execution.

          - `BetaManagedAgentsAlwaysAllowPolicy object`

            Tool calls are automatically approved without user confirmation.

          - `BetaManagedAgentsAlwaysAskPolicy object`

            Tool calls require user confirmation before execution.

          - `BetaManagedAgentsAutoPolicy object`

            The server decides each tool call individually. From the tool, its input, and the session content so far, it judges whether the call is safe to execute or high-risk: a safe call evaluates to allow, and a high-risk call evaluates to deny. If the server cannot reach a judgment, the call evaluates to ask, or to deny for some causes, such as when the organization is out of credits or has reached a spend limit.

    - `BetaManagedAgentsMCPToolset object`

      - `type: "mcp_toolset"`

      - `configs: array of BetaManagedAgentsMCPToolConfig`

        - `enabled: boolean`

        - `name: string`

        - `permission_policy: BetaManagedAgentsAlwaysAllowPolicy or BetaManagedAgentsAlwaysAskPolicy or BetaManagedAgentsAutoPolicy`

          Permission policy for tool execution.

          - `BetaManagedAgentsAlwaysAllowPolicy object`

            Tool calls are automatically approved without user confirmation.

          - `BetaManagedAgentsAlwaysAskPolicy object`

            Tool calls require user confirmation before execution.

          - `BetaManagedAgentsAutoPolicy object`

            The server decides each tool call individually. From the tool, its input, and the session content so far, it judges whether the call is safe to execute or high-risk: a safe call evaluates to allow, and a high-risk call evaluates to deny. If the server cannot reach a judgment, the call evaluates to ask, or to deny for some causes, such as when the organization is out of credits or has reached a spend limit.

      - `default_config: BetaManagedAgentsMCPToolsetDefaultConfig`

        Resolved default configuration for all tools from an MCP server.

        - `enabled: boolean`

        - `permission_policy: BetaManagedAgentsAlwaysAllowPolicy or BetaManagedAgentsAlwaysAskPolicy or BetaManagedAgentsAutoPolicy`

          Permission policy for tool execution.

          - `BetaManagedAgentsAlwaysAllowPolicy object`

            Tool calls are automatically approved without user confirmation.

          - `BetaManagedAgentsAlwaysAskPolicy object`

            Tool calls require user confirmation before execution.

          - `BetaManagedAgentsAutoPolicy object`

            The server decides each tool call individually. From the tool, its input, and the session content so far, it judges whether the call is safe to execute or high-risk: a safe call evaluates to allow, and a high-risk call evaluates to deny. If the server cannot reach a judgment, the call evaluates to ask, or to deny for some causes, such as when the organization is out of credits or has reached a spend limit.

      - `mcp_server_name: string`

    - `BetaManagedAgentsCustomTool object`

      A custom tool as returned in API responses.

      - `type: "custom"`

      - `description: string`

      - `input_schema: BetaManagedAgentsCustomToolInputSchema`

        JSON Schema for custom tool input parameters.

        - `type: "object"`

        - `properties: optional map[unknown] or null`

        - `required: optional array of string or null`

      - `name: string`

      - `permission_policy: optional BetaManagedAgentsAlwaysAllowPolicy or BetaManagedAgentsAlwaysAskPolicy or BetaManagedAgentsAutoPolicy`

        Permission policy for this tool. May be absent when none was set, in which case `always_allow` applies.

        - `BetaManagedAgentsAlwaysAllowPolicy object`

          Tool calls are automatically approved without user confirmation.

        - `BetaManagedAgentsAlwaysAskPolicy object`

          Tool calls require user confirmation before execution.

        - `BetaManagedAgentsAutoPolicy object`

          The server decides each tool call individually. From the tool, its input, and the session content so far, it judges whether the call is safe to execute or high-risk: a safe call evaluates to allow, and a high-risk call evaluates to deny. If the server cannot reach a judgment, the call evaluates to ask, or to deny for some causes, such as when the organization is out of credits or has reached a spend limit.

    - `BetaManagedAgentsMemoryToolset20261030 object`

      The memory toolset of an agent, with every default filled in.

      - `type: "memory_toolset_20261030"`

      - `configs: array of BetaManagedAgentsMemoryToolConfig`

        The entries sent in the request, in the same order. Empty if the request sent none.

        - `type: BetaManagedAgentsMemoryToolName`

          The same value as `name`.

          - `"memory_list"`

          - `"memory_read"`

          - `"memory_search"`

          - `"memory_write"`

          - `"memory_str_replace"`

          - `"memory_append"`

          - `"memory_delete"`

        - `enabled: boolean`

        - `name: BetaManagedAgentsMemoryToolName`

          Memory tool identifier. `memory_list`, `memory_read`, and `memory_search` read memory; `memory_write`, `memory_str_replace`, `memory_append`, and `memory_delete` write to it.

        - `permission_policy: BetaManagedAgentsAlwaysAllowPolicy or BetaManagedAgentsAlwaysAskPolicy or BetaManagedAgentsAutoPolicy`

          Permission policy for tool execution.

          - `BetaManagedAgentsAlwaysAllowPolicy object`

            Tool calls are automatically approved without user confirmation.

          - `BetaManagedAgentsAlwaysAskPolicy object`

            Tool calls require user confirmation before execution.

          - `BetaManagedAgentsAutoPolicy object`

            The server decides each tool call individually. From the tool, its input, and the session content so far, it judges whether the call is safe to execute or high-risk: a safe call evaluates to allow, and a high-risk call evaluates to deny. If the server cannot reach a judgment, the call evaluates to ask, or to deny for some causes, such as when the organization is out of credits or has reached a spend limit.

      - `default_config: BetaManagedAgentsAgentToolsetDefaultConfig`

        Resolved default configuration for agent tools.

  - `updated_at: string`

    When this version was written.

    format: date-time

  - `version: number`

    The agent's current version. Starts at 1 and increments when an update changes the agent.

    format: int32

  - `execution_identity: optional BetaManagedAgentsBedrockExecutionIdentity or null`

    The IAM role that a session of this agent can take when its create-session request names no role (see `execution_identity` on create session). Returned as an object: `{"type": "aws_role", "role_arn": "<role ARN>"}`. This field does not restrict the roles of the agent's sessions, because a create-session request can name another role. It is also not the execution role of the session's sandbox. Null only for an agent stored with no role, which no request can create.

    - `BetaManagedAgentsAWSRoleExecutionIdentity object`

      An AWS IAM role principal as returned in API responses.

      - `type: "aws_role"`

      - `role_arn: string`

        The IAM role's ARN.
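
The `url_sources` tool filters on `web_fetch` (`all`, `none`, `only`, `except`, or null) can be hard to compare in prose. This minimal sketch models them locally under the rules described for those fields. The helper `tool_results_contribute`, its arguments, and the tool names are hypothetical and are not part of the API.

```bash
# Hypothetical helper: prints "yes" if URLs in a tool's results may be fetched.
# Usage: tool_results_contribute <filter_type|null> <tool> [listed tool names...]
tool_results_contribute() {
  filter_type="$1"
  tool="$2"
  shift 2

  # "only" and "except" reject an empty tool list.
  if [ "$filter_type" = only ] || [ "$filter_type" = except ]; then
    if [ "$#" -eq 0 ]; then
      echo "empty tools list is rejected" >&2
      return 1
    fi
  fi

  # Names are compared exactly, so case matters.
  listed=no
  for name in "$@"; do
    if [ "$name" = "$tool" ]; then
      listed=yes
    fi
  done

  case "$filter_type" in
    null | all) echo yes ;;   # null means "not set", which allows everything
    none) echo no ;;
    only) echo "$listed" ;;
    except) if [ "$listed" = yes ]; then echo no; else echo yes; fi ;;
    *) echo "unknown filter type: $filter_type" >&2; return 1 ;;
  esac
}

# Hypothetical custom tool names, for illustration only.
tool_results_contribute only lookup_docs lookup_docs    # yes
tool_results_contribute only Lookup_Docs lookup_docs    # no
tool_results_contribute except lookup_docs read_inbox   # yes
```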

### Example

```bash
# Archives the agent $AGENT_ID. --aws-sigv4 requires curl 7.75.0 or later.
curl "https://bedrock.$AWS_REGION.amazonaws.com/anthropic/v1/agents/$AGENT_ID/archive" \
    -X POST \
    -H 'anthropic-version: 2026-10-21' \
    -H 'anthropic-beta: managed-agents-2026-04-01' \
    --aws-sigv4 "aws:amz:$AWS_REGION:bedrock" \
    --user "$AWS_ACCESS_KEY_ID:$AWS_SECRET_ACCESS_KEY" \
    -H "x-amz-security-token: $AWS_SESSION_TOKEN"
```
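
The `x-amz-security-token` header is only needed with temporary AWS credentials. One way to reuse the request in a script is a small wrapper that checks the agent ID against its documented pattern and adds the header only when `AWS_SESSION_TOKEN` is set. This is a sketch; the function name `archive_agent` is hypothetical, and it assumes the same environment variables as the request above.

```bash
# Hypothetical wrapper around the archive request.
# Assumes AWS_REGION, AWS_ACCESS_KEY_ID, and AWS_SECRET_ACCESS_KEY are set.
archive_agent() {
  agent_id="$1"

  # Reject malformed IDs locally, using the documented `id` pattern.
  if ! printf '%s\n' "$agent_id" |
    LC_ALL=C grep -Eq '^agent_(local_)?01[1-9A-HJ-NP-Za-km-z]{22}$'; then
    echo "invalid agent ID: $agent_id" >&2
    return 1
  fi

  # Collect the curl arguments in the positional parameters.
  set -- "https://bedrock.$AWS_REGION.amazonaws.com/anthropic/v1/agents/$agent_id/archive" \
    -X POST \
    -H 'anthropic-version: 2026-10-21' \
    -H 'anthropic-beta: managed-agents-2026-04-01' \
    --aws-sigv4 "aws:amz:$AWS_REGION:bedrock" \
    --user "$AWS_ACCESS_KEY_ID:$AWS_SECRET_ACCESS_KEY"

  # Send the session token only for temporary credentials.
  if [ -n "${AWS_SESSION_TOKEN:-}" ]; then
    set -- "$@" -H "x-amz-security-token: $AWS_SESSION_TOKEN"
  fi

  # --fail makes curl exit non-zero on HTTP error responses.
  curl --fail --silent --show-error "$@"
}
```

Call it as `archive_agent "$AGENT_ID"`.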

#### Response (200)

```json
{
  "id": "agent_011CZkYpogX7uDKUyvBTophP",
  "archived_at": null,
  "created_at": "2026-03-15T10:00:00Z",
  "created_by": {
    "arn": "arn:aws:iam::111122223333:role/ExampleRole",
    "role_id": "AROAEXAMPLEID",
    "type": "role_actor"
  },
  "description": "A general-purpose starter agent.",
  "mcp_servers": [
    {
      "gateway_arn": "arn:aws:bedrock-agentcore:us-east-1:111122223333:gateway/example-gateway-a1b2c3d4e5",
      "name": "example-mcp",
      "type": "aws_agentcore_gateway"
    }
  ],
  "metadata": {
    "foo": "bar"
  },
  "model": {
    "id": "us.anthropic.claude-sonnet-5-5",
    "effort": {
      "type": "low"
    },
    "inference_geo": "inference_geo",
    "speed": "standard"
  },
  "multiagent": null,
  "name": "My First Agent",
  "resource_arn": null,
  "skills": [
    {
      "path": "/workspace/skills",
      "type": "sandbox_path"
    }
  ],
  "system": "You are a general-purpose agent that can research, write code, run commands, and use connected tools to complete the user's task end to end.",
  "tools": [
    {
      "configs": [],
      "default_config": {
        "enabled": true,
        "permission_policy": {
          "type": "always_ask"
        }
      },
      "type": "agent_toolset_20260401"
    },
    {
      "configs": [],
      "default_config": {
        "enabled": true,
        "permission_policy": {
          "type": "always_ask"
        }
      },
      "mcp_server_name": "example-mcp",
      "type": "mcp_toolset"
    }
  ],
  "type": "agent",
  "updated_at": "2026-03-15T10:00:00Z",
  "version": 1,
  "execution_identity": {
    "role_arn": "arn:aws:iam::111122223333:role/ExampleAgentRole",
    "type": "aws_role"
  }
}
```
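
Both toolsets in this response default to `always_ask`. As a rough guide to how each `permission_policy` type resolves a tool call, the sketch below models the documented outcomes locally. The function `policy_outcome` and the judgment labels (`safe`, `high_risk`, `undecided`, `account_limit`) are hypothetical names for the cases described in the schema; the server makes the actual decision.

```bash
# Hypothetical model of the documented policy outcomes, not an API call.
# Usage: policy_outcome <policy type> [judgment label, used only by "auto"]
policy_outcome() {
  # A custom tool with no policy set behaves as always_allow.
  policy="${1:-always_allow}"
  judgment="${2:-undecided}"

  case "$policy" in
    always_allow) echo allow ;;
    always_ask) echo ask ;;
    auto)
      case "$judgment" in
        safe) echo allow ;;
        high_risk) echo deny ;;
        account_limit) echo deny ;;  # e.g. out of credits or at a spend limit
        *) echo ask ;;               # no judgment reached
      esac
      ;;
    *) echo "unknown policy: $policy" >&2; return 1 ;;
  esac
}

policy_outcome always_ask        # ask
policy_outcome auto high_risk    # deny
policy_outcome auto              # ask
```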

## Domain types

### Beta Managed Agents AWS Agent Core Gateway MCP Server

- `BetaManagedAgentsAWSAgentCoreGatewayMCPServer object`

  MCP server connection through an Amazon Bedrock AgentCore gateway, as returned in API responses.

  - `type: "aws_agentcore_gateway"`

  - `gateway_arn: string`

    ARN of the gateway.

  - `name: string`

    Unique name of this server, referenced by `mcp_toolset` configurations.
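
Assuming an `mcp_toolset` points at a server through its `mcp_server_name`, a quick local check can list toolsets whose name matches no entry in `mcp_servers`. This sketch requires `jq`; the helper `dangling_mcp_refs`, the trimmed agent object, and the name `missing-mcp` are hypothetical.

```bash
# Hypothetical helper (requires jq): reads an agent object on stdin and prints
# each mcp_server_name that has no matching name in mcp_servers.
dangling_mcp_refs() {
  jq -r '
    ([.tools[] | select(.type == "mcp_toolset") | .mcp_server_name]
      - [.mcp_servers[].name])
    | .[]
  '
}

# Trimmed, hypothetical agent object with one unmatched reference.
agent_json='{
  "mcp_servers": [{"type": "aws_agentcore_gateway", "name": "example-mcp"}],
  "tools": [
    {"type": "agent_toolset_20260401"},
    {"type": "mcp_toolset", "mcp_server_name": "example-mcp"},
    {"type": "mcp_toolset", "mcp_server_name": "missing-mcp"}
  ]
}'

printf '%s\n' "$agent_json" | dangling_mcp_refs   # missing-mcp
```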

### Beta Managed Agents AWS Agent Core Gateway MCP Server Params

- `BetaManagedAgentsAWSAgentCoreGatewayMCPServerParams object`

  MCP server connection through an Amazon Bedrock AgentCore gateway.

  - `type: "aws_agentcore_gateway"`

  - `gateway_arn: string`

    ARN of the gateway. Each MCP server on an agent must name a different gateway.

    minLength: 1, maxLength: 2048, pattern: ^arn:aws:bedrock-agentcore:[a-z]{2}(-[a-z]+)+-[0-9]:[0-9]{12}:gateway/([0-9a-z]-?){1,48}-[0-9a-z]{10}$

  - `name: string`

    Unique name for this server, referenced by `mcp_toolset` configurations. 1-255 characters.

    minLength: 1, maxLength: 255
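
The constraints above can be checked before a request is sent. This minimal sketch validates `gateway_arn` against the documented pattern and `name` against its length limits, then prints the object. The helper `gateway_mcp_server` is hypothetical, and it assumes the name contains no characters that need JSON escaping.

```bash
# Pattern copied from the gateway_arn constraint.
GATEWAY_ARN_PATTERN='^arn:aws:bedrock-agentcore:[a-z]{2}(-[a-z]+)+-[0-9]:[0-9]{12}:gateway/([0-9a-z]-?){1,48}-[0-9a-z]{10}$'

# Hypothetical helper. Usage: gateway_mcp_server <name> <gateway ARN>
gateway_mcp_server() {
  name="$1"
  arn="$2"

  # name must be 1-255 characters long.
  if [ "${#name}" -lt 1 ] || [ "${#name}" -gt 255 ]; then
    echo "name must be 1-255 characters" >&2
    return 1
  fi

  # LC_ALL=C keeps ranges such as [a-z] limited to ASCII.
  if ! printf '%s\n' "$arn" | LC_ALL=C grep -Eq "$GATEWAY_ARN_PATTERN"; then
    echo "invalid gateway ARN: $arn" >&2
    return 1
  fi

  # Assumption: name needs no JSON escaping (no quotes or backslashes).
  printf '{"type":"aws_agentcore_gateway","gateway_arn":"%s","name":"%s"}\n' "$arn" "$name"
}

gateway_mcp_server example-mcp \
  arn:aws:bedrock-agentcore:us-east-1:111122223333:gateway/example-gateway-a1b2c3d4e5
```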

### Beta Managed Agents Bedrock Agent

- `BetaManagedAgentsBedrockAgent object`

  A Managed Agents `agent` on Amazon Bedrock.

  - `type: "agent"`

  - `id: string`

    Unique identifier of the agent.

    pattern: ^agent_(local_)?01[1-9A-HJ-NP-Za-km-z]{22}$

  - `archived_at: string or null`

    When the agent was archived. Null if not archived.

    format: date-time

  - `created_at: string`

    When version 1 was created. The same on every version.

    format: date-time

  - `created_by: BetaManagedAgentsCallerIdentity or null`

    The caller that created the agent. The same on every version. Null when no creator was recorded.

    - `BetaManagedAgentsPersonActor object`

      A person who signed in through an identity provider.

      - `type: "person_actor"`

      - `issuer: string`

        The person's identity provider.

        maxLength: 512

      - `subject: string`

        The person's subject at that identity provider.

        maxLength: 1024

    - `BetaManagedAgentsRoleActor object`

      An IAM role.

      - `type: "role_actor"`

      - `arn: string`

        The IAM role's ARN.

        maxLength: 768

      - `role_id: string`

        The IAM role's unique ID.

        maxLength: 128

    - `BetaManagedAgentsIAMUserActor object`

      An IAM user.

      - `type: "iam_user_actor"`

      - `arn: string`

        The IAM user's ARN at the time of the request. Renaming the user changes its ARN but not its ID.

        maxLength: 768

      - `iam_user_id: string`

        The IAM user's unique ID.

        maxLength: 128

    - `BetaManagedAgentsRootUserActor object`

      The root user of an AWS account.

      - `type: "root_user_actor"`

      - `arn: string`

        The root user's ARN.

        maxLength: 768

  - `description: string or null`

    Description of what the agent does. Null until set.

  - `mcp_servers: array of BetaManagedAgentsGatewayMCPServer`

    MCP servers the agent connects to.

    - `BetaManagedAgentsAWSAgentCoreGatewayMCPServer object`

      MCP server connection through an Amazon Bedrock AgentCore gateway, as returned in API responses.

      - `type: "aws_agentcore_gateway"`

      - `gateway_arn: string`

        ARN of the gateway.

      - `name: string`

        Unique name of this server, referenced by `mcp_toolset` configurations.

  - `metadata: map[string]`

    Arbitrary key-value metadata.

  - `model: BetaManagedAgentsModelConfig`

    Model the agent uses.

    - `id: BetaManagedAgentsModel`

      The model that will power your agent.

      See [models](https://docs.anthropic.com/en/docs/models-overview) for additional details and options.

      - `"claude-opus-5-6"`

        Powerful intelligence for coding, knowledge work, and long-running agents

      - `"claude-sonnet-5-6"`

        Efficient model for coding and agents

      - `"claude-fable-5-2"`

        Built for the most ambitious work in coding, enterprise workflows, and the sciences

      - `"claude-haiku-5-5"`

        Fastest model for high-volume, real-time tasks

      - `"claude-sonnet-5-5"`

        Efficient model for coding and agents

      - `"claude-opus-5-5"`

        Powerful intelligence for coding, knowledge work, and long-running agents

      - `"claude-fable-5-1"`

        Frontier intelligence for ambitious tasks across coding, scientific discovery, and enterprise workflows

      - `"claude-sonnet-5"`

        Efficient model for coding and agents

      - `"claude-fable-5"`

        Next generation of intelligence for the hardest knowledge work and coding problems

      - `"claude-opus-5"`

        Powerful intelligence for long-running agents and coding

      - `"claude-opus-4-8"`

        Powerful intelligence for long-running agents and coding

      - `"claude-opus-4-7"`

        Powerful intelligence for long-running agents and coding

      - `"claude-opus-4-6"`

        Powerful intelligence for long-running agents and coding

      - `"claude-sonnet-4-6"`

        Best combination of speed and intelligence

      - `"claude-haiku-4-5"`

      - `"claude-haiku-4-5-20251001"`

      - `"claude-opus-4-5"`

        **Deprecated**: Will reach end-of-life on January 22, 2027. Please migrate to `claude-opus-5-5`. See [model deprecations](https://docs.anthropic.com/en/docs/resources/model-deprecations) for more information.

        Powerful intelligence for long-running agents and coding

      - `"claude-opus-4-5-20251101"`

        **Deprecated**: Will reach end-of-life on January 22, 2027. Please migrate to `claude-opus-5-5`. See [model deprecations](https://docs.anthropic.com/en/docs/resources/model-deprecations) for more information.

        Powerful intelligence for long-running agents and coding

      - `string`

    - `effort: optional BetaManagedAgentsEffortLow or BetaManagedAgentsEffortMedium or BetaManagedAgentsEffortHigh or 2 more`

      How hard Claude works on each inference call. One of `low`, `medium`, `high`, `xhigh`, or `max`. Always present on a saved agent: when not supplied, it resolves to the per-model default at save time.

      - `BetaManagedAgentsEffortLow object`

        Low effort. Favors latency over reasoning depth.

        - `type: "low"`

      - `BetaManagedAgentsEffortMedium object`

        Medium effort. Balances latency and reasoning depth.

        - `type: "medium"`

      - `BetaManagedAgentsEffortHigh object`

        High effort. Favors reasoning depth.

        - `type: "high"`

      - `BetaManagedAgentsEffortXHigh object`

        Extra-high effort. Not all models accept this level.

        - `type: "xhigh"`

      - `BetaManagedAgentsEffortMax object`

        Maximum effort. Favors reasoning depth over latency.

        - `type: "max"`

    - `inference_geo: optional string`

      Geographic region for model inference. When unset, requests use the workspace's `default_inference_geo`.

    - `speed: optional "standard" or "fast"`

      Inference speed mode. `fast` provides significantly faster output token generation at premium pricing. Defaults to `standard`. Not all models support `fast`; invalid combinations are rejected at create time.

      - `"standard"`

      - `"fast"`

  - `multiagent: BetaManagedAgentsBedrockMultiagent or null`

    Multiagent orchestration configuration. Null when the agent is single-threaded.

    - `BetaManagedAgentsBedrockMultiagentCoordinator object`

      Resolved coordinator topology with a concrete agent roster.

      - `type: "coordinator"`

      - `agents: array of BetaManagedAgentsBedrockMultiagentRosterEntry`

        Agents the coordinator may spawn as session threads, each resolved to a specific version.

        - `BetaManagedAgentsAgentReference object`

          A resolved agent reference with a concrete version.

          - `type: "agent"`

          - `id: string`

          - `version: number`

            format: int32

  - `name: string`

    Human-readable name of the agent.

  - `resource_arn: string or null`

    ARN of the agent itself, not of an IAM role. It never changes. Null for an agent that was created without one.

    maxLength: 512

  - `skills: array of BetaManagedAgentsSandboxSkill`

    Folders of skills available to the agent.

    - `BetaManagedAgentsSandboxPathSkill object`

      A folder in the session's sandbox that contains skills, as returned in API responses.

      - `type: "sandbox_path"`

      - `path: string`

        Absolute path of the folder.

    - `BetaManagedAgentsS3MountSkill object`

      An S3 folder that contains skills, as returned in API responses.

      - `type: "s3_mount"`

      - `mount_path: string`

        Where the folder is mounted in the sandbox.

      - `region: string`

        AWS Region of the bucket.

      - `s3_uri: string`

        The S3 folder, with exactly one trailing `/`. Any `{session_id}` in the value is returned as written.

  - `system: string or null`

    System prompt. Null until set.

  - `tools: array of BetaManagedAgentsBedrockAgentTool`

    Tool configurations available to the agent, with every default filled in.

    - `BetaManagedAgentsAgentToolset20260401 object`

      - `type: "agent_toolset_20260401"`

      - `configs: array of BetaManagedAgentsAgentToolConfig`

        - `BetaManagedAgentsBashToolConfig object`

          Configuration for the bash tool.

          - `type: "bash"`

          - `enabled: boolean`

          - `name: "bash"`

          - `permission_policy: BetaManagedAgentsAlwaysAllowPolicy or BetaManagedAgentsAlwaysAskPolicy or BetaManagedAgentsAutoPolicy`

            Permission policy for tool execution.

            - `BetaManagedAgentsAlwaysAllowPolicy object`

              Tool calls are automatically approved without user confirmation.

              - `type: "always_allow"`

            - `BetaManagedAgentsAlwaysAskPolicy object`

              Tool calls require user confirmation before execution.

              - `type: "always_ask"`

            - `BetaManagedAgentsAutoPolicy object`

              The server decides each tool call individually. Based on the tool, its input, and the session content so far, it judges whether the call is safe to execute or high-risk. A call judged safe evaluates to allow, and a call judged high-risk evaluates to deny. If the server cannot reach a judgment, the call evaluates to ask or, for some causes, to deny (for example, when the organization is out of credits or has reached a spend limit).

              - `type: "auto"`

        - `BetaManagedAgentsEditToolConfig object`

          Configuration for the edit tool.

          - `type: "edit"`

          - `enabled: boolean`

          - `name: "edit"`

          - `permission_policy: BetaManagedAgentsAlwaysAllowPolicy or BetaManagedAgentsAlwaysAskPolicy or BetaManagedAgentsAutoPolicy`

            Permission policy for tool execution.

            - `BetaManagedAgentsAlwaysAllowPolicy object`

              Tool calls are automatically approved without user confirmation.

            - `BetaManagedAgentsAlwaysAskPolicy object`

              Tool calls require user confirmation before execution.

            - `BetaManagedAgentsAutoPolicy object`

              The server decides each tool call individually. Based on the tool, its input, and the session content so far, it judges whether the call is safe to execute or high-risk. A call judged safe evaluates to allow, and a call judged high-risk evaluates to deny. If the server cannot reach a judgment, the call evaluates to ask or, for some causes, to deny (for example, when the organization is out of credits or has reached a spend limit).

        - `BetaManagedAgentsReadToolConfig object`

          Configuration for the read tool.

          - `type: "read"`

          - `enabled: boolean`

          - `name: "read"`

          - `permission_policy: BetaManagedAgentsAlwaysAllowPolicy or BetaManagedAgentsAlwaysAskPolicy or BetaManagedAgentsAutoPolicy`

            Permission policy for tool execution.

            - `BetaManagedAgentsAlwaysAllowPolicy object`

              Tool calls are automatically approved without user confirmation.

            - `BetaManagedAgentsAlwaysAskPolicy object`

              Tool calls require user confirmation before execution.

            - `BetaManagedAgentsAutoPolicy object`

              The server decides each tool call individually. Based on the tool, its input, and the session content so far, it judges whether the call is safe to execute or high-risk. A call judged safe evaluates to allow, and a call judged high-risk evaluates to deny. If the server cannot reach a judgment, the call evaluates to ask or, for some causes, to deny (for example, when the organization is out of credits or has reached a spend limit).

        - `BetaManagedAgentsWriteToolConfig object`

          Configuration for the write tool.

          - `type: "write"`

          - `enabled: boolean`

          - `name: "write"`

          - `permission_policy: BetaManagedAgentsAlwaysAllowPolicy or BetaManagedAgentsAlwaysAskPolicy or BetaManagedAgentsAutoPolicy`

            Permission policy for tool execution.

            - `BetaManagedAgentsAlwaysAllowPolicy object`

              Tool calls are automatically approved without user confirmation.

            - `BetaManagedAgentsAlwaysAskPolicy object`

              Tool calls require user confirmation before execution.

            - `BetaManagedAgentsAutoPolicy object`

              The server decides each tool call individually. Based on the tool, its input, and the session content so far, it judges whether the call is safe to execute or high-risk. A call judged safe evaluates to allow, and a call judged high-risk evaluates to deny. If the server cannot reach a judgment, the call evaluates to ask or, for some causes, to deny (for example, when the organization is out of credits or has reached a spend limit).

        - `BetaManagedAgentsGlobToolConfig object`

          Configuration for the glob tool.

          - `type: "glob"`

          - `enabled: boolean`

          - `name: "glob"`

          - `permission_policy: BetaManagedAgentsAlwaysAllowPolicy or BetaManagedAgentsAlwaysAskPolicy or BetaManagedAgentsAutoPolicy`

            Permission policy for tool execution.

            - `BetaManagedAgentsAlwaysAllowPolicy object`

              Tool calls are automatically approved without user confirmation.

            - `BetaManagedAgentsAlwaysAskPolicy object`

              Tool calls require user confirmation before execution.

            - `BetaManagedAgentsAutoPolicy object`

              The server decides each tool call individually. Based on the tool, its input, and the session content so far, it judges whether the call is safe to execute or high-risk. A call judged safe evaluates to allow, and a call judged high-risk evaluates to deny. If the server cannot reach a judgment, the call evaluates to ask or, for some causes, to deny (for example, when the organization is out of credits or has reached a spend limit).

        - `BetaManagedAgentsGrepToolConfig object`

          Configuration for the grep tool.

          - `type: "grep"`

          - `enabled: boolean`

          - `name: "grep"`

          - `permission_policy: BetaManagedAgentsAlwaysAllowPolicy or BetaManagedAgentsAlwaysAskPolicy or BetaManagedAgentsAutoPolicy`

            Permission policy for tool execution.

            - `BetaManagedAgentsAlwaysAllowPolicy object`

              Tool calls are automatically approved without user confirmation.

            - `BetaManagedAgentsAlwaysAskPolicy object`

              Tool calls require user confirmation before execution.

            - `BetaManagedAgentsAutoPolicy object`

              The server decides each tool call individually. Based on the tool, its input, and the session content so far, it judges whether the call is safe to execute or high-risk. A call judged safe evaluates to allow, and a call judged high-risk evaluates to deny. If the server cannot reach a judgment, the call evaluates to ask or, for some causes, to deny (for example, when the organization is out of credits or has reached a spend limit).

        - `BetaManagedAgentsWebFetchToolConfig object`

          Configuration for the `web_fetch` tool.

          - `type: "web_fetch"`

          - `enabled: boolean`

          - `name: "web_fetch"`

          - `permission_policy: BetaManagedAgentsAlwaysAllowPolicy or BetaManagedAgentsAlwaysAskPolicy or BetaManagedAgentsAutoPolicy`

            Permission policy for tool execution.

            - `BetaManagedAgentsAlwaysAllowPolicy object`

              Tool calls are automatically approved without user confirmation.

            - `BetaManagedAgentsAlwaysAskPolicy object`

              Tool calls require user confirmation before execution.

            - `BetaManagedAgentsAutoPolicy object`

              The server decides each tool call individually. Based on the tool, its input, and the session content so far, it judges whether the call is safe to execute or high-risk. A call judged safe evaluates to allow, and a call judged high-risk evaluates to deny. If the server cannot reach a judgment, the call evaluates to ask or, for some causes, to deny (for example, when the organization is out of credits or has reached a spend limit).

          - `url_sources: BetaManagedAgentsWebFetchURLSources or null`

            Which sources contribute URLs the tool may fetch. When set, it is always in object form. Null when not set, which allows every source.

            - `client_tool_results: BetaManagedAgentsWebFetchURLSourceToolFilter or null`

              Which custom tools' results contribute URLs that may be fetched. Null when not set, which allows every custom tool's results.

              - `BetaManagedAgentsWebFetchURLSourceAll object`

                Every URL from this source may be fetched. This is the default.

                - `type: "all"`

              - `BetaManagedAgentsWebFetchURLSourceNone object`

                This source contributes no URLs that may be fetched.

                - `type: "none"`

              - `BetaManagedAgentsWebFetchURLSourceOnly object`

                Only the named tools' results contribute URLs that may be fetched.

                - `type: "only"`

                - `tools: array of BetaManagedAgentsWebFetchURLSourceToolReference`

                  The tools whose results contribute. Between 1 and 128 entries, each with a different name. An empty list is rejected; use `"none"` to exclude every tool's results.

                  - `type: "tool_reference"`

                    Must be "tool_reference".

                  - `name: string`

                    Name of the tool. Matched exactly, so the comparison is case-sensitive.

                    minLength: 1, maxLength: 128

              - `BetaManagedAgentsWebFetchURLSourceExcept object`

                Every tool's results contribute URLs that may be fetched, except the named tools' results.

                - `type: "except"`

                - `tools: array of BetaManagedAgentsWebFetchURLSourceToolReference`

                  The tools whose results do not contribute. Between 1 and 128 entries, each with a different name. An empty list is rejected; use `"all"` to include every tool's results.

                  - `type: "tool_reference"`

                    Must be "tool_reference".

                  - `name: string`

                    Name of the tool. Matched exactly, so the comparison is case-sensitive.

                    minLength: 1, maxLength: 128

            - `server_tool_results: BetaManagedAgentsWebFetchURLSourceToolFilter or null`

              Which of the `web_search` and `web_fetch` tools' results contribute URLs that may be fetched. Null when not set, which allows both.

            - `user_input: BetaManagedAgentsWebFetchURLSourceUserInput or null`

              Whether URLs in the text of user messages may be fetched. Null when not set, which allows them.

              - `BetaManagedAgentsWebFetchURLSourceAll object`

                Every URL from this source may be fetched. This is the default.

              - `BetaManagedAgentsWebFetchURLSourceNone object`

                This source contributes no URLs that may be fetched.

          - `allowed_domains: optional array of string`

          - `blocked_domains: optional array of string`

          - `max_content_tokens: optional number or null`

            format: int32

        - `BetaManagedAgentsWebSearchToolConfig object`

          Configuration for the `web_search` tool.

          - `type: "web_search"`

          - `enabled: boolean`

          - `name: "web_search"`

          - `permission_policy: BetaManagedAgentsAlwaysAllowPolicy or BetaManagedAgentsAlwaysAskPolicy or BetaManagedAgentsAutoPolicy`

            Permission policy for tool execution.

            - `BetaManagedAgentsAlwaysAllowPolicy object`

              Tool calls are automatically approved without user confirmation.

            - `BetaManagedAgentsAlwaysAskPolicy object`

              Tool calls require user confirmation before execution.

            - `BetaManagedAgentsAutoPolicy object`

              The server decides each tool call individually. Based on the tool, its input, and the session content so far, it judges whether the call is safe to execute or high-risk. A call judged safe evaluates to allow, and a call judged high-risk evaluates to deny. If the server cannot reach a judgment, the call evaluates to ask or, for some causes, to deny (for example, when the organization is out of credits or has reached a spend limit).

          - `allowed_domains: optional array of string`

          - `blocked_domains: optional array of string`

          - `user_location: optional BetaManagedAgentsUserLocation or null`

            Approximate user location for search result localization.

            - `type: "approximate"`

              Location precision. Only "approximate" is supported.

            - `city: optional string or null`

              City name.

              minLength: 1, maxLength: 255

            - `country: optional string or null`

              Two-letter ISO 3166-1 country code, uppercase.

              pattern: ^[A-Z]{2}$

            - `region: optional string or null`

              Region or state name.

              minLength: 1, maxLength: 255

            - `timezone: optional string or null`

              IANA timezone identifier, e.g. "America/Los_Angeles".

              minLength: 1, maxLength: 255

      - `default_config: BetaManagedAgentsAgentToolsetDefaultConfig`

        Resolved default configuration for agent tools.

        - `enabled: boolean`

        - `permission_policy: BetaManagedAgentsAlwaysAllowPolicy or BetaManagedAgentsAlwaysAskPolicy or BetaManagedAgentsAutoPolicy`

          Permission policy for tool execution.

          - `BetaManagedAgentsAlwaysAllowPolicy object`

            Tool calls are automatically approved without user confirmation.

          - `BetaManagedAgentsAlwaysAskPolicy object`

            Tool calls require user confirmation before execution.

          - `BetaManagedAgentsAutoPolicy object`

            The server decides each tool call individually. Based on the tool, its input, and the session content so far, it judges whether the call is safe to execute or high-risk. A call judged safe evaluates to allow, and a call judged high-risk evaluates to deny. If the server cannot reach a judgment, the call evaluates to ask or, for some causes, to deny (for example, when the organization is out of credits or has reached a spend limit).

    - `BetaManagedAgentsMCPToolset object`

      - `type: "mcp_toolset"`

      - `configs: array of BetaManagedAgentsMCPToolConfig`

        - `enabled: boolean`

        - `name: string`

        - `permission_policy: BetaManagedAgentsAlwaysAllowPolicy or BetaManagedAgentsAlwaysAskPolicy or BetaManagedAgentsAutoPolicy`

          Permission policy for tool execution.

          - `BetaManagedAgentsAlwaysAllowPolicy object`

            Tool calls are automatically approved without user confirmation.

          - `BetaManagedAgentsAlwaysAskPolicy object`

            Tool calls require user confirmation before execution.

          - `BetaManagedAgentsAutoPolicy object`

            The server decides each tool call individually. Based on the tool, its input, and the session content so far, it judges whether the call is safe to execute or high-risk. A call judged safe evaluates to allow, and a call judged high-risk evaluates to deny. If the server cannot reach a judgment, the call evaluates to ask or, for some causes, to deny (for example, when the organization is out of credits or has reached a spend limit).

      - `default_config: BetaManagedAgentsMCPToolsetDefaultConfig`

        Resolved default configuration for all tools from an MCP server.

        - `enabled: boolean`

        - `permission_policy: BetaManagedAgentsAlwaysAllowPolicy or BetaManagedAgentsAlwaysAskPolicy or BetaManagedAgentsAutoPolicy`

          Permission policy for tool execution.

          - `BetaManagedAgentsAlwaysAllowPolicy object`

            Tool calls are automatically approved without user confirmation.

          - `BetaManagedAgentsAlwaysAskPolicy object`

            Tool calls require user confirmation before execution.

          - `BetaManagedAgentsAutoPolicy object`

            The server decides each tool call individually. Based on the tool, its input, and the session content so far, it judges whether the call is safe to execute or high-risk. A call judged safe evaluates to allow, and a call judged high-risk evaluates to deny. If the server cannot reach a judgment, the call evaluates to ask or, for some causes, to deny (for example, when the organization is out of credits or has reached a spend limit).

      - `mcp_server_name: string`

    - `BetaManagedAgentsCustomTool object`

      A custom tool as returned in API responses.

      - `type: "custom"`

      - `description: string`

      - `input_schema: BetaManagedAgentsCustomToolInputSchema`

        JSON Schema for custom tool input parameters.

        - `type: "object"`

        - `properties: optional map[unknown] or null`

        - `required: optional array of string or null`

      - `name: string`

      - `permission_policy: optional BetaManagedAgentsAlwaysAllowPolicy or BetaManagedAgentsAlwaysAskPolicy or BetaManagedAgentsAutoPolicy`

        Permission policy for this tool. Can be absent when none was set; an absent policy means `always_allow`.

        - `BetaManagedAgentsAlwaysAllowPolicy object`

          Tool calls are automatically approved without user confirmation.

        - `BetaManagedAgentsAlwaysAskPolicy object`

          Tool calls require user confirmation before execution.

        - `BetaManagedAgentsAutoPolicy object`

          The server decides each tool call individually. Based on the tool, its input, and the session content so far, it judges whether the call is safe to execute or high-risk. A call judged safe evaluates to allow, and a call judged high-risk evaluates to deny. If the server cannot reach a judgment, the call evaluates to ask or, for some causes, to deny (for example, when the organization is out of credits or has reached a spend limit).

    - `BetaManagedAgentsMemoryToolset20261030 object`

      The memory toolset of an agent, with every default filled in.

      - `type: "memory_toolset_20261030"`

      - `configs: array of BetaManagedAgentsMemoryToolConfig`

        The entries sent in the request, in the order they were sent. Empty if the request sent none.

        - `type: BetaManagedAgentsMemoryToolName`

          The same value as `name`.

          - `"memory_list"`

          - `"memory_read"`

          - `"memory_search"`

          - `"memory_write"`

          - `"memory_str_replace"`

          - `"memory_append"`

          - `"memory_delete"`

        - `enabled: boolean`

        - `name: BetaManagedAgentsMemoryToolName`

          Memory tool identifier. `memory_list`, `memory_read` and `memory_search` are read tools. `memory_write`, `memory_str_replace`, `memory_append` and `memory_delete` are write tools.

        - `permission_policy: BetaManagedAgentsAlwaysAllowPolicy or BetaManagedAgentsAlwaysAskPolicy or BetaManagedAgentsAutoPolicy`

          Permission policy for tool execution.

          - `BetaManagedAgentsAlwaysAllowPolicy object`

            Tool calls are automatically approved without user confirmation.

          - `BetaManagedAgentsAlwaysAskPolicy object`

            Tool calls require user confirmation before execution.

          - `BetaManagedAgentsAutoPolicy object`

            The server decides each tool call individually. Based on the tool, its input, and the session content so far, it judges whether the call is safe to execute or high-risk. A call judged safe evaluates to allow, and a call judged high-risk evaluates to deny. If the server cannot reach a judgment, the call evaluates to ask or, for some causes, to deny (for example, when the organization is out of credits or has reached a spend limit).

      - `default_config: BetaManagedAgentsAgentToolsetDefaultConfig`

        Resolved default configuration for agent tools.

  - `updated_at: string`

    When this version was written.

    format: date-time

  - `version: number`

    The agent's current version. Starts at 1 and increments when an update changes the agent.

    format: int32

  - `execution_identity: optional BetaManagedAgentsBedrockExecutionIdentity or null`

    The IAM role that a session of this agent can take when its create-session request names no role (see the description of `execution_identity` on create session). The value is an object of the form `{"type": "aws_role", "role_arn": "<role ARN>"}`. This field does not limit the roles of the agent's sessions: a create-session request can name another role. It is also not the execution role of the session's sandbox. The field is null only for an agent that was stored with no role, a state that no request can create.

    - `BetaManagedAgentsAWSRoleExecutionIdentity object`

      An AWS IAM role principal as returned in API responses.

      - `type: "aws_role"`

      - `role_arn: string`

        The IAM role's ARN.
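
The four `url_sources` tool filter variants (`all`, `none`, `only`, `except`) can be sketched as a client-side check. This is a minimal sketch of the rules described above, not the server's implementation. The helpers `validate_tool_filter` and `contributes_urls` and the tool name `lookup_docs` are hypothetical.

```python
from typing import Optional


# Hypothetical helper: checks the documented limits on `only` and `except`.
def validate_tool_filter(tool_filter: Optional[dict]) -> None:
    if tool_filter is None or tool_filter["type"] in ("all", "none"):
        return  # These forms carry no `tools` list.
    names = [ref["name"] for ref in tool_filter["tools"]]
    if not 1 <= len(names) <= 128:
        raise ValueError("tools must have between 1 and 128 entries")
    if len(set(names)) != len(names):
        raise ValueError("tool names must be different")
    if any(not 1 <= len(name) <= 128 for name in names):
        raise ValueError("each name must be 1 to 128 characters")


# Hypothetical helper: do this tool's results contribute fetchable URLs?
def contributes_urls(tool_filter: Optional[dict], tool_name: str) -> bool:
    if tool_filter is None or tool_filter["type"] == "all":
        return True  # Null behaves like `all`.
    if tool_filter["type"] == "none":
        return False
    # Names are matched exactly, so the comparison is case-sensitive.
    listed = any(ref["name"] == tool_name for ref in tool_filter["tools"])
    return listed if tool_filter["type"] == "only" else not listed


# `lookup_docs` is a hypothetical custom tool name.
only_docs = {
    "type": "only",
    "tools": [{"type": "tool_reference", "name": "lookup_docs"}],
}
validate_tool_filter(only_docs)
print(contributes_urls(only_docs, "lookup_docs"))  # True
print(contributes_urls(only_docs, "Lookup_Docs"))  # False
```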
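
One way to read a tool's permission policy from an entry in `tools` is sketched here. The `always_allow` default for a custom tool with no policy comes from the description above. Falling back to `default_config` when a tool has no entry in `configs` is an assumption, and the helper `effective_policy` and the sample values are hypothetical.

```python
# Hypothetical helper: returns the policy `type` that applies to one tool.
def effective_policy(tool: dict, tool_name: str) -> str:
    if tool["type"] == "custom":
        # An absent policy on a custom tool means always_allow.
        policy = tool.get("permission_policy")
        return policy["type"] if policy else "always_allow"
    # Toolsets: use the per-tool entry when one exists.
    for config in tool["configs"]:
        if config["name"] == tool_name:
            return config["permission_policy"]["type"]
    # Assumption: tools with no entry in `configs` use `default_config`.
    return tool["default_config"]["permission_policy"]["type"]


# Hypothetical sample toolset in the documented response shape.
toolset = {
    "type": "agent_toolset_20260401",
    "configs": [
        {
            "type": "bash",
            "name": "bash",
            "enabled": True,
            "permission_policy": {"type": "always_ask"},
        }
    ],
    "default_config": {"enabled": True, "permission_policy": {"type": "auto"}},
}
print(effective_policy(toolset, "bash"))  # always_ask
print(effective_policy(toolset, "read"))  # auto
```

A result of `auto` does not predict the outcome of any single call, because the server judges each call individually.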
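
The relationship between the agent's `execution_identity` and a create-session request can be sketched as a simple fallback. This sketch leaves out any further conditions in the create session description. The helper `candidate_role_arn` and the ARNs are hypothetical.

```python
from typing import Optional


# Hypothetical helper: the role ARN a session could take.
def candidate_role_arn(
    agent: dict, requested_role_arn: Optional[str]
) -> Optional[str]:
    # A create-session request can name another role; when it names none,
    # the session can take the agent's role.
    if requested_role_arn:
        return requested_role_arn
    identity = agent.get("execution_identity")
    return identity["role_arn"] if identity else None


# Hypothetical ARNs for illustration only.
agent = {
    "execution_identity": {
        "type": "aws_role",
        "role_arn": "arn:aws:iam::123456789012:role/agent-default",
    }
}
override = "arn:aws:iam::123456789012:role/session-override"
print(candidate_role_arn(agent, None))
print(candidate_role_arn(agent, override))
```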

### Beta Managed Agents Bedrock Agent List Item

- `BetaManagedAgentsBedrockAgentListItem object`

  A Managed Agents `agent` on Amazon Bedrock as returned in a list, which includes only these fields. To read the other fields, such as `system`, `tools` and `metadata`, retrieve the agent by its `id`, and also pass `version` to read a version other than the current one.

  - `type: "agent"`

  - `id: string`

    Unique identifier of the agent.

    pattern: ^agent_(local_)?01[1-9A-HJ-NP-Za-km-z]{22}$

  - `archived_at: string or null`

    When the agent was archived. Null if not archived.

    format: date-time

  - `created_at: string`

    When version 1 was created. The same on every version.

    format: date-time

  - `model: BetaManagedAgentsBedrockAgentListItemModel`

    Model the agent uses. A list returns only the model's `id`.

    - `id: BetaManagedAgentsModel`

      The model that will power your agent.

      See [models](https://docs.anthropic.com/en/docs/models-overview) for additional details and options.

      - `"claude-opus-5-6"`

        Powerful intelligence for coding, knowledge work, and long-running agents

      - `"claude-sonnet-5-6"`

        Efficient model for coding and agents

      - `"claude-fable-5-2"`

        Built for the most ambitious work in coding, enterprise workflows, and the sciences

      - `"claude-haiku-5-5"`

        Fastest model for high-volume, real-time tasks

      - `"claude-sonnet-5-5"`

        Efficient model for coding and agents

      - `"claude-opus-5-5"`

        Powerful intelligence for coding, knowledge work, and long-running agents

      - `"claude-fable-5-1"`

        Frontier intelligence for ambitious tasks across coding, scientific discovery, and enterprise workflows

      - `"claude-sonnet-5"`

        Efficient model for coding and agents

      - `"claude-fable-5"`

        Next generation of intelligence for the hardest knowledge work and coding problems

      - `"claude-opus-5"`

        Powerful intelligence for long-running agents and coding

      - `"claude-opus-4-8"`

        Powerful intelligence for long-running agents and coding

      - `"claude-opus-4-7"`

        Powerful intelligence for long-running agents and coding

      - `"claude-opus-4-6"`

        Powerful intelligence for long-running agents and coding

      - `"claude-sonnet-4-6"`

        Best combination of speed and intelligence

      - `"claude-haiku-4-5"`

      - `"claude-haiku-4-5-20251001"`

      - `"claude-opus-4-5"`

        **Deprecated**: Will reach end-of-life on January 22, 2027. Please migrate to claude-opus-5-5. Visit https://docs.anthropic.com/en/docs/resources/model-deprecations for more information.

        Powerful intelligence for long-running agents and coding

      - `"claude-opus-4-5-20251101"`

        **Deprecated**: Will reach end-of-life on January 22, 2027. Please migrate to claude-opus-5-5. Visit https://docs.anthropic.com/en/docs/resources/model-deprecations for more information.

        Powerful intelligence for long-running agents and coding

      - `string`

  - `name: string`

    Human-readable name of the agent.

  - `resource_arn: string or null`

    ARN of the agent itself, not of an IAM role. It never changes. Null for an agent that was created without one.

    maxLength: 512

  - `updated_at: string`

    When this version was written.

    format: date-time

  - `version: number`

    The version of the agent that this item shows. In the list of agents, it is the agent's current version. In the list of an agent's versions, each item shows a different version. Starts at 1 and increments when an update changes the agent.

    format: int32
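
As a minimal sketch, a client can check a list item's `id` against the documented pattern and work out which values it needs to retrieve the full agent. The helper `retrieval_key` and the sample ID are hypothetical, and the sketch does not show how the values are sent in a request.

```python
import re

# The documented `id` pattern; fullmatch anchors it at both ends.
AGENT_ID = re.compile(r"agent_(local_)?01[1-9A-HJ-NP-Za-km-z]{22}")


# Hypothetical helper: values needed to retrieve the agent behind a list item.
def retrieval_key(item: dict, current_version: int) -> dict:
    if not AGENT_ID.fullmatch(item["id"]):
        raise ValueError(f"unexpected agent id: {item['id']!r}")
    key = {"id": item["id"]}
    # `version` is needed only for a version other than the current one.
    if item["version"] != current_version:
        key["version"] = item["version"]
    return key


# Hypothetical ID built to match the pattern.
sample_id = "agent_01" + "A" * 22
print(retrieval_key({"id": sample_id, "version": 3}, current_version=3))
print(retrieval_key({"id": sample_id, "version": 1}, current_version=3))
```

The character class in the pattern excludes `0`, `I`, `O` and `l` from the final 22 characters.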

### Beta Managed Agents Bedrock Agent List Item Model

- `BetaManagedAgentsBedrockAgentListItemModel object`

  The model of an `agent` in a list on Amazon Bedrock: its ID only. Retrieve the agent to read the model's other settings.

  - `id: BetaManagedAgentsModel`

    The model that will power your agent.

    See [models](https://docs.anthropic.com/en/docs/models-overview) for additional details and options.

    - `"claude-opus-5-6"`

      Powerful intelligence for coding, knowledge work, and long-running agents

    - `"claude-sonnet-5-6"`

      Efficient model for coding and agents

    - `"claude-fable-5-2"`

      Built for the most ambitious work in coding, enterprise workflows, and the sciences

    - `"claude-haiku-5-5"`

      Fastest model for high-volume, real-time tasks

    - `"claude-sonnet-5-5"`

      Efficient model for coding and agents

    - `"claude-opus-5-5"`

      Powerful intelligence for coding, knowledge work, and long-running agents

    - `"claude-fable-5-1"`

      Frontier intelligence for ambitious tasks across coding, scientific discovery, and enterprise workflows

    - `"claude-sonnet-5"`

      Efficient model for coding and agents

    - `"claude-fable-5"`

      Next generation of intelligence for the hardest knowledge work and coding problems

    - `"claude-opus-5"`

      Powerful intelligence for long-running agents and coding

    - `"claude-opus-4-8"`

      Powerful intelligence for long-running agents and coding

    - `"claude-opus-4-7"`

      Powerful intelligence for long-running agents and coding

    - `"claude-opus-4-6"`

      Powerful intelligence for long-running agents and coding

    - `"claude-sonnet-4-6"`

      Best combination of speed and intelligence

    - `"claude-haiku-4-5"`

    - `"claude-haiku-4-5-20251001"`

    - `"claude-opus-4-5"`

      **Deprecated**: Will reach end-of-life on January 22, 2027. Please migrate to claude-opus-5-5. Visit https://docs.anthropic.com/en/docs/resources/model-deprecations for more information.

      Powerful intelligence for long-running agents and coding

    - `"claude-opus-4-5-20251101"`

      **Deprecated**: Will reach end-of-life on January 22, 2027. Please migrate to claude-opus-5-5. Visit https://docs.anthropic.com/en/docs/resources/model-deprecations for more information.

      Powerful intelligence for long-running agents and coding

    - `string`
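
Because list items include the model `id`, a client can scan a list for agents that use a deprecated model without retrieving each one. This is a minimal sketch: the deprecated IDs, replacement and date come from the notices above, while the helper `needs_migration` and the sample items are hypothetical.

```python
from datetime import date

# Deprecated model ID -> (suggested replacement, end-of-life date).
DEPRECATED = {
    "claude-opus-4-5": ("claude-opus-5-5", date(2027, 1, 22)),
    "claude-opus-4-5-20251101": ("claude-opus-5-5", date(2027, 1, 22)),
}


# Hypothetical helper: maps each affected agent name to its replacement model.
def needs_migration(items: list) -> dict:
    result = {}
    for item in items:
        # `id` can be any string, so unknown values are skipped, not rejected.
        entry = DEPRECATED.get(item["model"]["id"])
        if entry is not None:
            result[item["name"]] = entry[0]
    return result


# Hypothetical list items, trimmed to the fields used here.
items = [
    {"name": "old-agent", "model": {"id": "claude-opus-4-5"}},
    {"name": "new-agent", "model": {"id": "claude-opus-5-5"}},
]
print(needs_migration(items))  # {'old-agent': 'claude-opus-5-5'}
```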

### Beta Managed Agents Bedrock Agent Tool

- `BetaManagedAgentsBedrockAgentTool = BetaManagedAgentsAgentToolset20260401 or BetaManagedAgentsMCPToolset or BetaManagedAgentsCustomTool or BetaManagedAgentsMemoryToolset20261030`

  Union type for tool configurations returned in API responses on Amazon Bedrock.

  - `BetaManagedAgentsAgentToolset20260401 object`

    - `type: "agent_toolset_20260401"`

    - `configs: array of BetaManagedAgentsAgentToolConfig`

      - `BetaManagedAgentsBashToolConfig object`

        Configuration for the bash tool.

        - `type: "bash"`

        - `enabled: boolean`

        - `name: "bash"`

        - `permission_policy: BetaManagedAgentsAlwaysAllowPolicy or BetaManagedAgentsAlwaysAskPolicy or BetaManagedAgentsAutoPolicy`

          Permission policy for tool execution.

          - `BetaManagedAgentsAlwaysAllowPolicy object`

            Tool calls are automatically approved without user confirmation.

            - `type: "always_allow"`

          - `BetaManagedAgentsAlwaysAskPolicy object`

            Tool calls require user confirmation before execution.

            - `type: "always_ask"`

          - `BetaManagedAgentsAutoPolicy object`

            The server decides each tool call individually. Based on the tool, its input, and the session content so far, it judges whether the call is safe to execute or high-risk. A call judged safe evaluates to allow, and a call judged high-risk evaluates to deny. If the server cannot reach a judgment, the call evaluates to ask or, for some causes, to deny (for example, when the organization is out of credits or has reached a spend limit).

            - `type: "auto"`

      - `BetaManagedAgentsEditToolConfig object`

        Configuration for the edit tool.

        - `type: "edit"`

        - `enabled: boolean`

        - `name: "edit"`

        - `permission_policy: BetaManagedAgentsAlwaysAllowPolicy or BetaManagedAgentsAlwaysAskPolicy or BetaManagedAgentsAutoPolicy`

          Permission policy for tool execution.

          - `BetaManagedAgentsAlwaysAllowPolicy object`

            Tool calls are automatically approved without user confirmation.

          - `BetaManagedAgentsAlwaysAskPolicy object`

            Tool calls require user confirmation before execution.

          - `BetaManagedAgentsAutoPolicy object`

            The server decides each tool call individually. Based on the tool, its input, and the session content so far, it judges whether the call is safe to execute or high-risk. A call judged safe evaluates to allow, and a call judged high-risk evaluates to deny. If the server cannot reach a judgment, the call evaluates to ask or, for some causes, to deny (for example, when the organization is out of credits or has reached a spend limit).

      - `BetaManagedAgentsReadToolConfig object`

        Configuration for the read tool.

        - `type: "read"`

        - `enabled: boolean`

        - `name: "read"`

        - `permission_policy: BetaManagedAgentsAlwaysAllowPolicy or BetaManagedAgentsAlwaysAskPolicy or BetaManagedAgentsAutoPolicy`

          Permission policy for tool execution.

          - `BetaManagedAgentsAlwaysAllowPolicy object`

            Tool calls are automatically approved without user confirmation.

          - `BetaManagedAgentsAlwaysAskPolicy object`

            Tool calls require user confirmation before execution.

          - `BetaManagedAgentsAutoPolicy object`

            The server evaluates each tool call individually. Based on the tool, its input, and the session content so far, it allows calls it judges safe and denies calls it judges high-risk. If the server cannot reach a judgment, the call evaluates to ask, or for some causes to deny, for example when the organization is out of credits or has reached a spend limit.

      - `BetaManagedAgentsWriteToolConfig object`

        Configuration for the write tool.

        - `type: "write"`

        - `enabled: boolean`

        - `name: "write"`

        - `permission_policy: BetaManagedAgentsAlwaysAllowPolicy or BetaManagedAgentsAlwaysAskPolicy or BetaManagedAgentsAutoPolicy`

          Permission policy for tool execution.

          - `BetaManagedAgentsAlwaysAllowPolicy object`

            Tool calls are automatically approved without user confirmation.

          - `BetaManagedAgentsAlwaysAskPolicy object`

            Tool calls require user confirmation before execution.

          - `BetaManagedAgentsAutoPolicy object`

            The server evaluates each tool call individually. Based on the tool, its input, and the session content so far, it allows calls it judges safe and denies calls it judges high-risk. If the server cannot reach a judgment, the call evaluates to ask, or for some causes to deny, for example when the organization is out of credits or has reached a spend limit.

      - `BetaManagedAgentsGlobToolConfig object`

        Configuration for the glob tool.

        - `type: "glob"`

        - `enabled: boolean`

        - `name: "glob"`

        - `permission_policy: BetaManagedAgentsAlwaysAllowPolicy or BetaManagedAgentsAlwaysAskPolicy or BetaManagedAgentsAutoPolicy`

          Permission policy for tool execution.

          - `BetaManagedAgentsAlwaysAllowPolicy object`

            Tool calls are automatically approved without user confirmation.

          - `BetaManagedAgentsAlwaysAskPolicy object`

            Tool calls require user confirmation before execution.

          - `BetaManagedAgentsAutoPolicy object`

            The server evaluates each tool call individually. Based on the tool, its input, and the session content so far, it allows calls it judges safe and denies calls it judges high-risk. If the server cannot reach a judgment, the call evaluates to ask, or for some causes to deny, for example when the organization is out of credits or has reached a spend limit.

      - `BetaManagedAgentsGrepToolConfig object`

        Configuration for the grep tool.

        - `type: "grep"`

        - `enabled: boolean`

        - `name: "grep"`

        - `permission_policy: BetaManagedAgentsAlwaysAllowPolicy or BetaManagedAgentsAlwaysAskPolicy or BetaManagedAgentsAutoPolicy`

          Permission policy for tool execution.

          - `BetaManagedAgentsAlwaysAllowPolicy object`

            Tool calls are automatically approved without user confirmation.

          - `BetaManagedAgentsAlwaysAskPolicy object`

            Tool calls require user confirmation before execution.

          - `BetaManagedAgentsAutoPolicy object`

            The server evaluates each tool call individually. Based on the tool, its input, and the session content so far, it allows calls it judges safe and denies calls it judges high-risk. If the server cannot reach a judgment, the call evaluates to ask, or for some causes to deny, for example when the organization is out of credits or has reached a spend limit.

      - `BetaManagedAgentsWebFetchToolConfig object`

        Configuration for the web_fetch tool.

        - `type: "web_fetch"`

        - `enabled: boolean`

        - `name: "web_fetch"`

        - `permission_policy: BetaManagedAgentsAlwaysAllowPolicy or BetaManagedAgentsAlwaysAskPolicy or BetaManagedAgentsAutoPolicy`

          Permission policy for tool execution.

          - `BetaManagedAgentsAlwaysAllowPolicy object`

            Tool calls are automatically approved without user confirmation.

          - `BetaManagedAgentsAlwaysAskPolicy object`

            Tool calls require user confirmation before execution.

          - `BetaManagedAgentsAutoPolicy object`

            The server evaluates each tool call individually. Based on the tool, its input, and the session content so far, it allows calls it judges safe and denies calls it judges high-risk. If the server cannot reach a judgment, the call evaluates to ask, or for some causes to deny, for example when the organization is out of credits or has reached a spend limit.

        - `url_sources: BetaManagedAgentsWebFetchURLSources or null`

          Which sources contribute URLs the tool may fetch, always in the object form. Null when not set, which allows every source.

          - `client_tool_results: BetaManagedAgentsWebFetchURLSourceToolFilter or null`

            Which custom tools' results contribute URLs that may be fetched. Null when not set, which allows every custom tool's results.

            - `BetaManagedAgentsWebFetchURLSourceAll object`

              Every URL from this source may be fetched. This is the default.

              - `type: "all"`

            - `BetaManagedAgentsWebFetchURLSourceNone object`

              This source contributes no URLs that may be fetched.

              - `type: "none"`

            - `BetaManagedAgentsWebFetchURLSourceOnly object`

              Only the named tools' results contribute URLs that may be fetched.

              - `type: "only"`

              - `tools: array of BetaManagedAgentsWebFetchURLSourceToolReference`

                The tools whose results contribute. Between 1 and 128 entries, each with a different name. An empty list is rejected; use "none" to exclude every tool's results.

                - `type: "tool_reference"`

                  Must be "tool_reference".

                - `name: string`

                  Name of the tool. Matched exactly, so the comparison is case-sensitive.

                  minLength: 1, maxLength: 128

            - `BetaManagedAgentsWebFetchURLSourceExcept object`

              Results from every tool except the named ones contribute URLs that may be fetched.

              - `type: "except"`

              - `tools: array of BetaManagedAgentsWebFetchURLSourceToolReference`

                The tools whose results do not contribute. Between 1 and 128 entries, each with a different name. An empty list is rejected; use "all" to include every tool's results.

                - `type: "tool_reference"`

                  Must be "tool_reference".

                - `name: string`

                  Name of the tool. Matched exactly, so the comparison is case-sensitive.

                  minLength: 1, maxLength: 128

          - `server_tool_results: BetaManagedAgentsWebFetchURLSourceToolFilter or null`

            Which of the web_search and web_fetch tools' results contribute URLs that may be fetched. Null when not set, which allows both.

          - `user_input: BetaManagedAgentsWebFetchURLSourceUserInput or null`

            Whether URLs in the text of user messages may be fetched. Null when not set, which allows them.

            - `BetaManagedAgentsWebFetchURLSourceAll object`

              Every URL from this source may be fetched. This is the default.

            - `BetaManagedAgentsWebFetchURLSourceNone object`

              This source contributes no URLs that may be fetched.

        - `allowed_domains: optional array of string`

        - `blocked_domains: optional array of string`

        - `max_content_tokens: optional number or null`

          format: int32

      - `BetaManagedAgentsWebSearchToolConfig object`

        Configuration for the web_search tool.

        - `type: "web_search"`

        - `enabled: boolean`

        - `name: "web_search"`

        - `permission_policy: BetaManagedAgentsAlwaysAllowPolicy or BetaManagedAgentsAlwaysAskPolicy or BetaManagedAgentsAutoPolicy`

          Permission policy for tool execution.

          - `BetaManagedAgentsAlwaysAllowPolicy object`

            Tool calls are automatically approved without user confirmation.

          - `BetaManagedAgentsAlwaysAskPolicy object`

            Tool calls require user confirmation before execution.

          - `BetaManagedAgentsAutoPolicy object`

            The server evaluates each tool call individually. Based on the tool, its input, and the session content so far, it allows calls it judges safe and denies calls it judges high-risk. If the server cannot reach a judgment, the call evaluates to ask, or for some causes to deny, for example when the organization is out of credits or has reached a spend limit.

        - `allowed_domains: optional array of string`

        - `blocked_domains: optional array of string`

        - `user_location: optional BetaManagedAgentsUserLocation or null`

          Approximate user location for search result localization.

          - `type: "approximate"`

            Location precision. Only "approximate" is supported.

          - `city: optional string or null`

            City name.

            minLength: 1, maxLength: 255

          - `country: optional string or null`

            Two-letter ISO 3166-1 country code, uppercase.

            pattern: ^[A-Z]{2}$

          - `region: optional string or null`

            Region or state name.

            minLength: 1, maxLength: 255

          - `timezone: optional string or null`

            IANA timezone identifier, e.g. "America/Los_Angeles".

            minLength: 1, maxLength: 255

    - `default_config: BetaManagedAgentsAgentToolsetDefaultConfig`

      Resolved default configuration for agent tools.

      - `enabled: boolean`

      - `permission_policy: BetaManagedAgentsAlwaysAllowPolicy or BetaManagedAgentsAlwaysAskPolicy or BetaManagedAgentsAutoPolicy`

        Permission policy for tool execution.

        - `BetaManagedAgentsAlwaysAllowPolicy object`

          Tool calls are automatically approved without user confirmation.

        - `BetaManagedAgentsAlwaysAskPolicy object`

          Tool calls require user confirmation before execution.

        - `BetaManagedAgentsAutoPolicy object`

          The server evaluates each tool call individually. Based on the tool, its input, and the session content so far, it allows calls it judges safe and denies calls it judges high-risk. If the server cannot reach a judgment, the call evaluates to ask, or for some causes to deny, for example when the organization is out of credits or has reached a spend limit.

  - `BetaManagedAgentsMCPToolset object`

    - `type: "mcp_toolset"`

    - `configs: array of BetaManagedAgentsMCPToolConfig`

      - `enabled: boolean`

      - `name: string`

      - `permission_policy: BetaManagedAgentsAlwaysAllowPolicy or BetaManagedAgentsAlwaysAskPolicy or BetaManagedAgentsAutoPolicy`

        Permission policy for tool execution.

        - `BetaManagedAgentsAlwaysAllowPolicy object`

          Tool calls are automatically approved without user confirmation.

        - `BetaManagedAgentsAlwaysAskPolicy object`

          Tool calls require user confirmation before execution.

        - `BetaManagedAgentsAutoPolicy object`

          The server evaluates each tool call individually. Based on the tool, its input, and the session content so far, it allows calls it judges safe and denies calls it judges high-risk. If the server cannot reach a judgment, the call evaluates to ask, or for some causes to deny, for example when the organization is out of credits or has reached a spend limit.

    - `default_config: BetaManagedAgentsMCPToolsetDefaultConfig`

      Resolved default configuration for all tools from an MCP server.

      - `enabled: boolean`

      - `permission_policy: BetaManagedAgentsAlwaysAllowPolicy or BetaManagedAgentsAlwaysAskPolicy or BetaManagedAgentsAutoPolicy`

        Permission policy for tool execution.

        - `BetaManagedAgentsAlwaysAllowPolicy object`

          Tool calls are automatically approved without user confirmation.

        - `BetaManagedAgentsAlwaysAskPolicy object`

          Tool calls require user confirmation before execution.

        - `BetaManagedAgentsAutoPolicy object`

          The server evaluates each tool call individually. Based on the tool, its input, and the session content so far, it allows calls it judges safe and denies calls it judges high-risk. If the server cannot reach a judgment, the call evaluates to ask, or for some causes to deny, for example when the organization is out of credits or has reached a spend limit.

    - `mcp_server_name: string`

  - `BetaManagedAgentsCustomTool object`

    A custom tool as returned in API responses.

    - `type: "custom"`

    - `description: string`

    - `input_schema: BetaManagedAgentsCustomToolInputSchema`

      JSON Schema for custom tool input parameters.

      - `type: "object"`

      - `properties: optional map[unknown] or null`

      - `required: optional array of string or null`

    - `name: string`

    - `permission_policy: optional BetaManagedAgentsAlwaysAllowPolicy or BetaManagedAgentsAlwaysAskPolicy or BetaManagedAgentsAutoPolicy`

      Permission policy for this tool. May be absent if no policy was set, in which case `always_allow` applies.

      - `BetaManagedAgentsAlwaysAllowPolicy object`

        Tool calls are automatically approved without user confirmation.

      - `BetaManagedAgentsAlwaysAskPolicy object`

        Tool calls require user confirmation before execution.

      - `BetaManagedAgentsAutoPolicy object`

        The server evaluates each tool call individually. Based on the tool, its input, and the session content so far, it allows calls it judges safe and denies calls it judges high-risk. If the server cannot reach a judgment, the call evaluates to ask, or for some causes to deny, for example when the organization is out of credits or has reached a spend limit.

  - `BetaManagedAgentsMemoryToolset20261030 object`

    The memory toolset of an agent, with every default filled in.

    - `type: "memory_toolset_20261030"`

    - `configs: array of BetaManagedAgentsMemoryToolConfig`

      The entries sent in the request, in the same order. Empty if the request sent none.

      - `type: BetaManagedAgentsMemoryToolName`

        The same value as `name`.

        - `"memory_list"`

        - `"memory_read"`

        - `"memory_search"`

        - `"memory_write"`

        - `"memory_str_replace"`

        - `"memory_append"`

        - `"memory_delete"`

      - `enabled: boolean`

      - `name: BetaManagedAgentsMemoryToolName`

        Memory tool identifier. `memory_list`, `memory_read` and `memory_search` are read tools. `memory_write`, `memory_str_replace`, `memory_append` and `memory_delete` are write tools.

      - `permission_policy: BetaManagedAgentsAlwaysAllowPolicy or BetaManagedAgentsAlwaysAskPolicy or BetaManagedAgentsAutoPolicy`

        Permission policy for tool execution.

        - `BetaManagedAgentsAlwaysAllowPolicy object`

          Tool calls are automatically approved without user confirmation.

        - `BetaManagedAgentsAlwaysAskPolicy object`

          Tool calls require user confirmation before execution.

        - `BetaManagedAgentsAutoPolicy object`

          The server evaluates each tool call individually. Based on the tool, its input, and the session content so far, it allows calls it judges safe and denies calls it judges high-risk. If the server cannot reach a judgment, the call evaluates to ask, or for some causes to deny, for example when the organization is out of credits or has reached a spend limit.

    - `default_config: BetaManagedAgentsAgentToolsetDefaultConfig`

      Resolved default configuration for agent tools.
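
The `client_tool_results` and `server_tool_results` filters above share four variants plus null. The following is a minimal sketch of how those variants could be read, assuming the filter has been parsed from JSON into a plain dictionary. The function `tool_contributes_urls` and the tool names `lookup_ticket` and `search_wiki` are hypothetical; the sketch restates the documented rules and is not the server's implementation.

```python
from typing import Any, Optional


def tool_contributes_urls(
    tool_filter: Optional[dict[str, Any]], tool_name: str
) -> bool:
    """Hypothetical helper: may results from tool_name supply fetchable URLs?"""
    # Null means the filter was not set, which allows every tool's results.
    if tool_filter is None:
        return True

    kind = tool_filter["type"]
    if kind == "all":
        return True
    if kind == "none":
        return False
    if kind in ("only", "except"):
        # Names are matched exactly, so the lookup is case-sensitive.
        listed = tool_name in {ref["name"] for ref in tool_filter["tools"]}
        return listed if kind == "only" else not listed
    raise ValueError(f"unknown filter type: {kind!r}")


# Assumed sample filter; "lookup_ticket" is a hypothetical custom tool name.
only_tickets = {
    "type": "only",
    "tools": [{"type": "tool_reference", "name": "lookup_ticket"}],
}

print(tool_contributes_urls(only_tickets, "lookup_ticket"))  # True
print(tool_contributes_urls(only_tickets, "Lookup_Ticket"))  # False
print(tool_contributes_urls(None, "search_wiki"))  # True
```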

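To audit which tools can run without confirmation, a client can combine each toolset's `configs` with its `default_config`. The sketch below assumes that a memory tool with no `configs` entry falls back to `default_config`. The helper names, the sample toolset, and the custom tool `lookup_ticket` are hypothetical.

```python
from typing import Any

# Write tools as listed for BetaManagedAgentsMemoryToolName.
MEMORY_WRITE_TOOLS = (
    "memory_write",
    "memory_str_replace",
    "memory_append",
    "memory_delete",
)


def effective_config(toolset: dict[str, Any], name: str) -> tuple[bool, str]:
    """Hypothetical helper: return (enabled, policy type) for one tool."""
    for entry in toolset["configs"]:
        if entry["name"] == name:
            return entry["enabled"], entry["permission_policy"]["type"]
    # Assumption: tools without a configs entry use default_config.
    default = toolset["default_config"]
    return default["enabled"], default["permission_policy"]["type"]


def unattended_writes(toolset: dict[str, Any]) -> list[str]:
    """Hypothetical helper: enabled write tools whose policy is always_allow."""
    return [
        name
        for name in MEMORY_WRITE_TOOLS
        if effective_config(toolset, name) == (True, "always_allow")
    ]


def custom_tool_policy(tool: dict[str, Any]) -> str:
    """Hypothetical helper: an absent policy on a custom tool means always_allow."""
    return tool.get("permission_policy", {"type": "always_allow"})["type"]


# Assumed sample response fragment.
memory_toolset = {
    "type": "memory_toolset_20261030",
    "default_config": {
        "enabled": True,
        "permission_policy": {"type": "always_allow"},
    },
    "configs": [
        {
            "type": "memory_delete",
            "name": "memory_delete",
            "enabled": True,
            "permission_policy": {"type": "always_ask"},
        },
        {
            "type": "memory_append",
            "name": "memory_append",
            "enabled": False,
            "permission_policy": {"type": "always_allow"},
        },
    ],
}

print(unattended_writes(memory_toolset))  # ['memory_write', 'memory_str_replace']
print(custom_tool_policy({"type": "custom", "name": "lookup_ticket"}))  # always_allow
```

Tools under the `auto` policy are left out of this result because the server decides those calls one at a time, although it may still allow a given call without asking.
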
### Beta Managed Agents Bedrock Agent Tool Params
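
As an illustration of the union described below, this minimal sketch builds a `tools` array with per-tool overrides and checks it for the `web_fetch` and `web_search` entries that Amazon Bedrock rejects. The helper `unsupported_on_bedrock` and the chosen policies are assumptions for the example, not part of the API.

```python
import json
from typing import Any

# Naming either tool in configs fails with a 400 error, even when disabled.
UNSUPPORTED_TOOLS = {"web_fetch", "web_search"}


def unsupported_on_bedrock(tools: list[dict[str, Any]]) -> list[str]:
    """Hypothetical helper: list configs entries that Bedrock would reject."""
    return [
        config["name"]
        for tool in tools
        if tool["type"] == "agent_toolset_20260401"
        for config in tool.get("configs", [])
        if config["name"] in UNSUPPORTED_TOOLS
    ]


# Assumed policy choices, for illustration only.
tools = [
    {
        "type": "agent_toolset_20260401",
        "configs": [
            {"name": "bash", "permission_policy": {"type": "always_ask"}},
            {"name": "read", "permission_policy": {"type": "always_allow"}},
            {"name": "edit", "permission_policy": {"type": "auto"}},
            {"name": "write", "enabled": False},
        ],
    }
]

# A configuration that disables web_search by name is still rejected.
rejected = [
    {
        "type": "agent_toolset_20260401",
        "configs": [{"name": "web_search", "enabled": False}],
    }
]

print(unsupported_on_bedrock(tools))  # []
print(unsupported_on_bedrock(rejected))  # ['web_search']
print(json.dumps({"tools": tools}, indent=2))
```

The check deliberately ignores `enabled`: the fix is to remove the entry, not to disable it.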

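The schema below also documents the `web_fetch` parameters, although Amazon Bedrock rejects that tool. As a reading aid, this sketch restates two of those rules: the `url_sources` string shorthand and the `allowed_domains` and `blocked_domains` host match. The helper names and sample URLs are hypothetical.

```python
from typing import Any, Union
from urllib.parse import urlsplit


def normalize_url_source(value: Union[str, dict[str, Any]]) -> dict[str, Any]:
    """Hypothetical helper: expand "all" or "none" into the object form."""
    if isinstance(value, str):
        if value not in ("all", "none"):
            raise ValueError(f"unknown shorthand: {value!r}")
        return {"type": value}
    return value


def host_matches(host: str, domains: list[str]) -> bool:
    """Hypothetical helper: True if host is a listed domain or a subdomain of one."""
    return any(host == d or host.endswith("." + d) for d in domains)


def passes_domain_filter(config: dict[str, Any], url: str) -> bool:
    """Hypothetical helper: apply allowed_domains or blocked_domains to a URL."""
    allowed = config.get("allowed_domains")
    blocked = config.get("blocked_domains")
    if allowed is not None and blocked is not None:
        raise ValueError("allowed_domains and blocked_domains cannot be combined")
    for domains in (allowed, blocked):
        if domains is not None and not 1 <= len(domains) <= 64:
            raise ValueError("a domain list needs between 1 and 64 entries")

    host = urlsplit(url).hostname or ""  # hostname is returned in lowercase
    if allowed is not None:
        return host_matches(host, allowed)
    if blocked is not None:
        return not host_matches(host, blocked)
    return True


config = {"name": "web_fetch", "allowed_domains": ["example.com"]}
print(normalize_url_source("none"))  # {'type': 'none'}
print(passes_domain_filter(config, "https://docs.example.com/a"))  # True
print(passes_domain_filter(config, "https://notexample.com/"))  # False
```

The leading dot in the suffix test keeps `notexample.com` from matching `example.com`.
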
- `BetaManagedAgentsBedrockAgentToolParams = BetaManagedAgentsAgentToolset20260401Params or BetaManagedAgentsMCPToolsetParams or BetaManagedAgentsCustomToolParams or BetaManagedAgentsMemoryToolset20261030Params`

  Union type for tool configurations in the tools array of an agent on Amazon Bedrock.

  Amazon Bedrock does not support the `web_fetch` and `web_search` tools, so `agent_toolset_20260401` holds only `bash`, `read`, `write`, `edit`, `glob` and `grep`. A request fails with a 400 error if a `configs` entry of an `agent_toolset_20260401` tool names `web_fetch` or `web_search`, even with `enabled: false`.

  - `BetaManagedAgentsAgentToolset20260401Params object`

    Configuration for built-in agent tools. Use this to enable or disable groups of tools available to the agent.

    - `type: "agent_toolset_20260401"`

    - `configs: optional array of BetaManagedAgentsAgentToolConfigParams`

      Per-tool configuration overrides.

      - `BetaManagedAgentsBashToolConfigParams object`

        Configuration override for the bash tool.

        - `type: optional "bash"`

        - `name: "bash"`

          Must be "bash".

        - `enabled: optional boolean or null`

          Whether this tool is enabled and available to Claude. Overrides the default_config setting.

        - `permission_policy: optional BetaManagedAgentsAlwaysAllowPolicy or BetaManagedAgentsAlwaysAskPolicy or BetaManagedAgentsAutoPolicy or null`

          Permission policy for this tool. Controls whether tool calls are auto-approved or require confirmation.

          - `BetaManagedAgentsAlwaysAllowPolicy object`

            Tool calls are automatically approved without user confirmation.

            - `type: "always_allow"`

          - `BetaManagedAgentsAlwaysAskPolicy object`

            Tool calls require user confirmation before execution.

            - `type: "always_ask"`

          - `BetaManagedAgentsAutoPolicy object`

            The server evaluates each tool call individually. Based on the tool, its input, and the session content so far, it allows calls it judges safe and denies calls it judges high-risk. If the server cannot reach a judgment, the call evaluates to ask, or for some causes to deny, for example when the organization is out of credits or has reached a spend limit.

            - `type: "auto"`

      - `BetaManagedAgentsEditToolConfigParams object`

        Configuration override for the edit tool.

        - `type: optional "edit"`

        - `name: "edit"`

          Must be "edit".

        - `enabled: optional boolean or null`

          Whether this tool is enabled and available to Claude. Overrides the default_config setting.

        - `permission_policy: optional BetaManagedAgentsAlwaysAllowPolicy or BetaManagedAgentsAlwaysAskPolicy or BetaManagedAgentsAutoPolicy or null`

          Permission policy for this tool. Controls whether tool calls are auto-approved or require confirmation.

          - `BetaManagedAgentsAlwaysAllowPolicy object`

            Tool calls are automatically approved without user confirmation.

          - `BetaManagedAgentsAlwaysAskPolicy object`

            Tool calls require user confirmation before execution.

          - `BetaManagedAgentsAutoPolicy object`

            The server evaluates each tool call individually. Based on the tool, its input, and the session content so far, it allows calls it judges safe and denies calls it judges high-risk. If the server cannot reach a judgment, the call evaluates to ask, or for some causes to deny, for example when the organization is out of credits or has reached a spend limit.

      - `BetaManagedAgentsReadToolConfigParams object`

        Configuration override for the read tool.

        - `type: optional "read"`

        - `name: "read"`

          Must be "read".

        - `enabled: optional boolean or null`

          Whether this tool is enabled and available to Claude. Overrides the default_config setting.

        - `permission_policy: optional BetaManagedAgentsAlwaysAllowPolicy or BetaManagedAgentsAlwaysAskPolicy or BetaManagedAgentsAutoPolicy or null`

          Permission policy for this tool. Controls whether tool calls are auto-approved or require confirmation.

          - `BetaManagedAgentsAlwaysAllowPolicy object`

            Tool calls are automatically approved without user confirmation.

          - `BetaManagedAgentsAlwaysAskPolicy object`

            Tool calls require user confirmation before execution.

          - `BetaManagedAgentsAutoPolicy object`

            The server evaluates each tool call individually. Based on the tool, its input, and the session content so far, it allows calls it judges safe and denies calls it judges high-risk. If the server cannot reach a judgment, the call evaluates to ask, or for some causes to deny, for example when the organization is out of credits or has reached a spend limit.

      - `BetaManagedAgentsWriteToolConfigParams object`

        Configuration override for the write tool.

        - `type: optional "write"`

        - `name: "write"`

          Must be "write".

        - `enabled: optional boolean or null`

          Whether this tool is enabled and available to Claude. Overrides the default_config setting.

        - `permission_policy: optional BetaManagedAgentsAlwaysAllowPolicy or BetaManagedAgentsAlwaysAskPolicy or BetaManagedAgentsAutoPolicy or null`

          Permission policy for this tool. Controls whether tool calls are auto-approved or require confirmation.

          - `BetaManagedAgentsAlwaysAllowPolicy object`

            Tool calls are automatically approved without user confirmation.

          - `BetaManagedAgentsAlwaysAskPolicy object`

            Tool calls require user confirmation before execution.

          - `BetaManagedAgentsAutoPolicy object`

            The server evaluates each tool call individually. Based on the tool, its input, and the session content so far, it allows calls it judges safe and denies calls it judges high-risk. If the server cannot reach a judgment, the call evaluates to ask, or for some causes to deny, for example when the organization is out of credits or has reached a spend limit.

      - `BetaManagedAgentsGlobToolConfigParams object`

        Configuration override for the glob tool.

        - `type: optional "glob"`

        - `name: "glob"`

          Must be "glob".

        - `enabled: optional boolean or null`

          Whether this tool is enabled and available to Claude. Overrides the default_config setting.

        - `permission_policy: optional BetaManagedAgentsAlwaysAllowPolicy or BetaManagedAgentsAlwaysAskPolicy or BetaManagedAgentsAutoPolicy or null`

          Permission policy for this tool. Controls whether tool calls are auto-approved or require confirmation.

          - `BetaManagedAgentsAlwaysAllowPolicy object`

            Tool calls are automatically approved without user confirmation.

          - `BetaManagedAgentsAlwaysAskPolicy object`

            Tool calls require user confirmation before execution.

          - `BetaManagedAgentsAutoPolicy object`

            The server evaluates each tool call individually. Based on the tool, its input, and the session content so far, it allows calls it judges safe and denies calls it judges high-risk. If the server cannot reach a judgment, the call evaluates to ask, or for some causes to deny, for example when the organization is out of credits or has reached a spend limit.

      - `BetaManagedAgentsGrepToolConfigParams object`

        Configuration override for the grep tool.

        - `type: optional "grep"`

        - `name: "grep"`

          Must be "grep".

        - `enabled: optional boolean or null`

          Whether this tool is enabled and available to Claude. Overrides the default_config setting.

        - `permission_policy: optional BetaManagedAgentsAlwaysAllowPolicy or BetaManagedAgentsAlwaysAskPolicy or BetaManagedAgentsAutoPolicy or null`

          Permission policy for this tool. Controls whether tool calls are auto-approved or require confirmation.

          - `BetaManagedAgentsAlwaysAllowPolicy object`

            Tool calls are automatically approved without user confirmation.

          - `BetaManagedAgentsAlwaysAskPolicy object`

            Tool calls require user confirmation before execution.

          - `BetaManagedAgentsAutoPolicy object`

            The server evaluates each tool call individually. Based on the tool, its input, and the session content so far, it allows calls it judges safe and denies calls it judges high-risk. If the server cannot reach a judgment, the call evaluates to ask, or for some causes to deny, for example when the organization is out of credits or has reached a spend limit.

      - `BetaManagedAgentsWebFetchToolConfigParams object`

        Configuration override for the web_fetch tool. On Amazon Bedrock, a request that includes this entry fails with a 400 error.

        - `type: optional "web_fetch"`

        - `name: "web_fetch"`

          Must be "web_fetch".

        - `allowed_domains: optional array of string`

          Only fetch URLs whose host is one of these domains or a subdomain of one. Each entry is a plain hostname like "docs.example.com" (no scheme, port, or path). At most 64 entries; an empty list is rejected (omit the field instead). Cannot be combined with blocked_domains.

        - `blocked_domains: optional array of string`

          Never fetch URLs whose host is one of these domains or a subdomain of one. Each entry is a plain hostname like "ads.example.com" (no scheme, port, or path). At most 64 entries; an empty list is rejected (omit the field instead). Cannot be combined with allowed_domains.

        - `enabled: optional boolean or null`

          Whether this tool is enabled and available to Claude. Overrides the default_config setting.

        - `max_content_tokens: optional number or null`

          Maximum number of tokens of fetched text content to include in context per call. Does not apply to binary content such as PDFs.

          format: int32

        - `permission_policy: optional BetaManagedAgentsAlwaysAllowPolicy or BetaManagedAgentsAlwaysAskPolicy or BetaManagedAgentsAutoPolicy or null`

          Permission policy for this tool. Controls whether tool calls are auto-approved or require confirmation.

          - `BetaManagedAgentsAlwaysAllowPolicy object`

            Tool calls are automatically approved without user confirmation.

          - `BetaManagedAgentsAlwaysAskPolicy object`

            Tool calls require user confirmation before execution.

          - `BetaManagedAgentsAutoPolicy object`

            The server evaluates each tool call individually. Based on the tool, its input, and the session content so far, it allows calls it judges safe and denies calls it judges high-risk. If the server cannot reach a judgment, the call evaluates to ask, or for some causes to deny, for example when the organization is out of credits or has reached a spend limit.

        - `url_sources: optional BetaManagedAgentsWebFetchURLSourcesParams or null`

          Which sources contribute URLs the tool may fetch. Omit to allow every source.

          - `client_tool_results: optional BetaManagedAgentsWebFetchURLSourceToolFilterParams or null`

            Which custom tools' results contribute URLs that may be fetched: "all" (the default), "none", or an "only" or "except" list. Each name in a list must be a custom tool in the same `tools` array.

            - `BetaManagedAgentsWebFetchURLSourceShorthand = "all" or "none"`

              String form of a `url_sources` value that has no field other than its type: `"all"` means `{"type": "all"}` and `"none"` means `{"type": "none"}`.

              - `"all"`

              - `"none"`

            - `BetaManagedAgentsWebFetchURLSourceToolFilter = BetaManagedAgentsWebFetchURLSourceAll or BetaManagedAgentsWebFetchURLSourceNone or BetaManagedAgentsWebFetchURLSourceOnly or BetaManagedAgentsWebFetchURLSourceExcept`

              Which tools' results contribute URLs that may be fetched.

              - `BetaManagedAgentsWebFetchURLSourceAll object`

                Every URL from this source may be fetched. This is the default.

                - `type: "all"`

              - `BetaManagedAgentsWebFetchURLSourceNone object`

                This source contributes no URLs that may be fetched.

                - `type: "none"`

              - `BetaManagedAgentsWebFetchURLSourceOnly object`

                Only the named tools' results contribute URLs that may be fetched.

                - `type: "only"`

                - `tools: array of BetaManagedAgentsWebFetchURLSourceToolReference`

                  The tools whose results contribute. Between 1 and 128 entries, each with a different name. An empty list is rejected; use "none" to exclude every tool's results.

                  - `type: "tool_reference"`

                    Must be "tool_reference".

                  - `name: string`

                    Name of the tool. Matched exactly, so the comparison is case-sensitive.

                    minLength: 1, maxLength: 128

              - `BetaManagedAgentsWebFetchURLSourceExcept object`

                Results from every tool except the named ones contribute URLs that may be fetched.

                - `type: "except"`

                - `tools: array of BetaManagedAgentsWebFetchURLSourceToolReference`

                  The tools whose results do not contribute. Between 1 and 128 entries, each with a different name. An empty list is rejected; use "all" to include every tool's results.

                  - `type: "tool_reference"`

                    Must be "tool_reference".

                  - `name: string`

                    Name of the tool. Matched exactly, so the comparison is case-sensitive.

                    minLength: 1, maxLength: 128

          - `server_tool_results: optional BetaManagedAgentsWebFetchURLSourceToolFilterParams or null`

            Which of the web_search and web_fetch tools' results contribute URLs that may be fetched: "all" (the default), "none", or an "only" or "except" list. Each name in a list must be "web_search" or "web_fetch".

          - `user_input: optional BetaManagedAgentsWebFetchURLSourceUserInputParams or null`

            Whether URLs in the text of user messages may be fetched: "all" (the default) or "none".

            - `BetaManagedAgentsWebFetchURLSourceShorthand = "all" or "none"`

              String form of a `url_sources` value that has no field other than its type: `"all"` means `{"type": "all"}` and `"none"` means `{"type": "none"}`.

            - `BetaManagedAgentsWebFetchURLSourceUserInput = BetaManagedAgentsWebFetchURLSourceAll or BetaManagedAgentsWebFetchURLSourceNone`

              Whether URLs in the text of user messages may be fetched.

              - `BetaManagedAgentsWebFetchURLSourceAll object`

                Every URL from this source may be fetched. This is the default.

              - `BetaManagedAgentsWebFetchURLSourceNone object`

                This source contributes no URLs that may be fetched.

      - `BetaManagedAgentsWebSearchToolConfigParams object`

        Configuration override for the `web_search` tool.

        - `type: optional "web_search"`

        - `name: "web_search"`

          Must be "web_search".

        - `allowed_domains: optional array of string`

          Only return search results whose host is one of these domains or a subdomain of one. Each entry is a plain hostname like "docs.example.com" (no scheme or port; an optional path suffix is accepted). At most 64 entries; an empty list is rejected (omit the field instead). Cannot be combined with `blocked_domains`.

        - `blocked_domains: optional array of string`

          Never return search results whose host is one of these domains or a subdomain of one. Each entry is a plain hostname like "ads.example.com" (no scheme or port; an optional path suffix is accepted). At most 64 entries; an empty list is rejected (omit the field instead). Cannot be combined with `allowed_domains`.

        - `enabled: optional boolean or null`

          Whether this tool is enabled and available to Claude. Overrides the `default_config` setting.

        - `permission_policy: optional BetaManagedAgentsAlwaysAllowPolicy or BetaManagedAgentsAlwaysAskPolicy or BetaManagedAgentsAutoPolicy or null`

          Permission policy for this tool. Controls whether tool calls are auto-approved or require confirmation.

          - `BetaManagedAgentsAlwaysAllowPolicy object`

            Tool calls are automatically approved without user confirmation.

          - `BetaManagedAgentsAlwaysAskPolicy object`

            Tool calls require user confirmation before execution.

          - `BetaManagedAgentsAutoPolicy object`

            The server decides each tool call individually. Based on the tool, its input, and the session content so far, it judges whether the call is safe to execute or high-risk: a safe call evaluates to allow, and a high-risk call evaluates to deny. If the server cannot reach a judgment, the call evaluates to ask or, for some causes, to deny (for example, when the organization is out of credits or has reached a spend limit).

        - `user_location: optional BetaManagedAgentsUserLocation or null`

          Approximate user location for search result localization.

          - `type: "approximate"`

            Location precision. Only "approximate" is supported.

          - `city: optional string or null`

            City name.

            minLength: 1, maxLength: 255

          - `country: optional string or null`

            Two-letter ISO 3166-1 country code, uppercase.

            pattern: ^[A-Z]{2}$

          - `region: optional string or null`

            Region or state name.

            minLength: 1, maxLength: 255

          - `timezone: optional string or null`

            IANA timezone identifier, e.g. "America/Los_Angeles".

            minLength: 1, maxLength: 255

    - `default_config: optional BetaManagedAgentsAgentToolsetDefaultConfigParams or null`

      Default configuration applied to all tools in this set.

      - `enabled: optional boolean or null`

        Whether tools are enabled and available to Claude by default. Defaults to true if not specified.

      - `permission_policy: optional BetaManagedAgentsAlwaysAllowPolicy or BetaManagedAgentsAlwaysAskPolicy or BetaManagedAgentsAutoPolicy or null`

        Default permission policy for tools. Controls whether tool calls are auto-approved or require confirmation.

        - `BetaManagedAgentsAlwaysAllowPolicy object`

          Tool calls are automatically approved without user confirmation.

        - `BetaManagedAgentsAlwaysAskPolicy object`

          Tool calls require user confirmation before execution.

        - `BetaManagedAgentsAutoPolicy object`

          The server decides each tool call individually. Based on the tool, its input, and the session content so far, it judges whether the call is safe to execute or high-risk: a safe call evaluates to allow, and a high-risk call evaluates to deny. If the server cannot reach a judgment, the call evaluates to ask or, for some causes, to deny (for example, when the organization is out of credits or has reached a spend limit).

  - `BetaManagedAgentsMCPToolsetParams object`

    Configuration for tools from an MCP server defined in `mcp_servers`.

    - `type: "mcp_toolset"`

    - `mcp_server_name: string`

      Name of the MCP server. Must match a server name from the `mcp_servers` array. 1-255 characters.

      minLength: 1, maxLength: 255

    - `configs: optional array of BetaManagedAgentsMCPToolConfigParams`

      Per-tool configuration overrides.

      - `name: string`

        Name of the MCP tool to configure. 1-128 characters.

        minLength: 1, maxLength: 128

      - `enabled: optional boolean or null`

        Whether this tool is enabled. Overrides the `default_config` setting.

      - `permission_policy: optional BetaManagedAgentsAlwaysAllowPolicy or BetaManagedAgentsAlwaysAskPolicy or BetaManagedAgentsAutoPolicy or null`

        Permission policy for this tool. Overrides the `default_config` setting.

        - `BetaManagedAgentsAlwaysAllowPolicy object`

          Tool calls are automatically approved without user confirmation.

        - `BetaManagedAgentsAlwaysAskPolicy object`

          Tool calls require user confirmation before execution.

        - `BetaManagedAgentsAutoPolicy object`

          The server decides each tool call individually. Based on the tool, its input, and the session content so far, it judges whether the call is safe to execute or high-risk: a safe call evaluates to allow, and a high-risk call evaluates to deny. If the server cannot reach a judgment, the call evaluates to ask or, for some causes, to deny (for example, when the organization is out of credits or has reached a spend limit).

    - `default_config: optional BetaManagedAgentsMCPToolsetDefaultConfigParams or null`

      Default configuration for all tools from this server.

      - `enabled: optional boolean or null`

        Whether tools are enabled by default. Defaults to true if not specified.

      - `permission_policy: optional BetaManagedAgentsAlwaysAllowPolicy or BetaManagedAgentsAlwaysAskPolicy or BetaManagedAgentsAutoPolicy or null`

        Default permission policy for tools from this server.

        - `BetaManagedAgentsAlwaysAllowPolicy object`

          Tool calls are automatically approved without user confirmation.

        - `BetaManagedAgentsAlwaysAskPolicy object`

          Tool calls require user confirmation before execution.

        - `BetaManagedAgentsAutoPolicy object`

          The server decides each tool call individually. Based on the tool, its input, and the session content so far, it judges whether the call is safe to execute or high-risk: a safe call evaluates to allow, and a high-risk call evaluates to deny. If the server cannot reach a judgment, the call evaluates to ask or, for some causes, to deny (for example, when the organization is out of credits or has reached a spend limit).

  - `BetaManagedAgentsCustomToolParams object`

    A custom tool that the API client, rather than the agent, runs. Calls reach the client as `agent.custom_tool_use` events, and each event says what the client does next. The tool's `permission_policy` sets how the server decides each call: it allows the call (`always_allow`), asks for a `user.tool_confirmation` first (`always_ask`), or judges each call and then allows it, asks for confirmation, or refuses it (`auto`).

    - `type: "custom"`

    - `description: string`

      Description of what the tool does, shown to the agent to help it decide when to use the tool.

      minLength: 1

    - `input_schema: BetaManagedAgentsCustomToolInputSchema`

      JSON Schema defining the expected input parameters for the tool.

      - `type: "object"`

      - `properties: optional map[unknown] or null`

      - `required: optional array of string or null`

    - `name: string`

      Unique name for the tool. 1-128 characters; letters, digits, underscores, and hyphens.

      minLength: 1, maxLength: 128, pattern: ^[a-zA-Z0-9_-]{1,128}$

    - `permission_policy: optional BetaManagedAgentsAlwaysAllowPolicy or BetaManagedAgentsAlwaysAskPolicy or BetaManagedAgentsAutoPolicy or null`

      Permission policy for this tool, evaluated by the server for each call. The decision is in `evaluated_permission` on the call's `agent.custom_tool_use` event. On allow, the client runs the tool and sends `user.custom_tool_result`. On ask, the client first answers with a `user.tool_confirmation` naming the event ID and, if it allowed the call, runs the tool and sends `user.custom_tool_result` for the same ID. On deny, the client does not run the tool: the server itself closes the call with an error result, any result the client sends for that ID has no effect, and the agent continues. Defaults to `always_allow`.

      - `BetaManagedAgentsAlwaysAllowPolicy object`

        Tool calls are automatically approved without user confirmation.

      - `BetaManagedAgentsAlwaysAskPolicy object`

        Tool calls require user confirmation before execution.

      - `BetaManagedAgentsAutoPolicy object`

        The server decides each tool call individually. Based on the tool, its input, and the session content so far, it judges whether the call is safe to execute or high-risk: a safe call evaluates to allow, and a high-risk call evaluates to deny. If the server cannot reach a judgment, the call evaluates to ask or, for some causes, to deny (for example, when the organization is out of credits or has reached a spend limit).

  - `BetaManagedAgentsMemoryToolset20261030Params object`

    Gives an agent the memory tools, through which it reads and writes the memory stores attached to its session. An entry with `type` alone enables every memory tool with `always_allow`.

    A thread is offered a memory tool only if its own agent's entry enables it and the session has a `memory_store` resource. A tool that writes also needs a store attached as `read_write`.

    - `type: "memory_toolset_20261030"`

    - `configs: optional array of BetaManagedAgentsMemoryToolConfigParams or null`

      Per-tool configuration overrides. Null is treated as an empty array.

      - `type: optional BetaManagedAgentsMemoryToolName`

        Optional. Must equal `name`.

        - `"memory_list"`

        - `"memory_read"`

        - `"memory_search"`

        - `"memory_write"`

        - `"memory_str_replace"`

        - `"memory_append"`

        - `"memory_delete"`

      - `name: BetaManagedAgentsMemoryToolName`

        The memory tool this entry configures. At most one entry per tool.

      - `enabled: optional boolean or null`

        Whether this tool is enabled and available to Claude. Overrides the `default_config` setting.

      - `permission_policy: optional BetaManagedAgentsAlwaysAllowPolicy or BetaManagedAgentsAlwaysAskPolicy or BetaManagedAgentsAutoPolicy or null`

        Permission policy for this tool. Overrides the `default_config` setting.

        - `BetaManagedAgentsAlwaysAllowPolicy object`

          Tool calls are automatically approved without user confirmation.

        - `BetaManagedAgentsAlwaysAskPolicy object`

          Tool calls require user confirmation before execution.

        - `BetaManagedAgentsAutoPolicy object`

          The server decides each tool call individually. Based on the tool, its input, and the session content so far, it judges whether the call is safe to execute or high-risk: a safe call evaluates to allow, and a high-risk call evaluates to deny. If the server cannot reach a judgment, the call evaluates to ask or, for some causes, to deny (for example, when the organization is out of credits or has reached a spend limit).

    - `default_config: optional BetaManagedAgentsAgentToolsetDefaultConfigParams or null`

      Default configuration applied to all tools in this set. `enabled` defaults to true and `permission_policy` defaults to `always_allow`.
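
The domain rules for the `web_search` configuration override can be checked before a request is sent. The following is a minimal sketch: `web_search_config` and `host_matches` are hypothetical helpers, not part of the API, the domain and location values are placeholders, and `host_matches` ignores the optional path suffix.

```python
def web_search_config(allowed=None, blocked=None, location=None):
    """Build a web_search override (hypothetical helper)."""
    if allowed is not None and blocked is not None:
        raise ValueError("allowed_domains and blocked_domains cannot be combined")
    config = {"name": "web_search"}
    for field, domains in (("allowed_domains", allowed), ("blocked_domains", blocked)):
        if domains is None:
            continue  # Omit the field rather than sending an empty list.
        if not 1 <= len(domains) <= 64:
            raise ValueError(f"{field} needs 1 to 64 entries")
        config[field] = list(domains)
    if location is not None:
        # "approximate" is the only supported location type.
        config["user_location"] = {"type": "approximate", **location}
    return config


def host_matches(host, domain):
    """True if host is the domain or a subdomain of it (hypothetical helper).

    Simplification: path suffixes on entries are not handled.
    """
    return host == domain or host.endswith("." + domain)


# Placeholder values.
search_config = web_search_config(
    allowed=["example.com"],
    location={"country": "US", "timezone": "America/Los_Angeles"},
)
```

Under this reading, an entry of `example.com` covers `docs.example.com` but not `badexample.com`.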
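
The custom tool flow depends on the `evaluated_permission` value of each `agent.custom_tool_use` event. This sketch defines a custom tool and lists the event types a client would send for each decision. The `lookup_order` tool and the `events_to_send` helper are hypothetical, and it assumes the decision arrives as one of the strings `"allow"`, `"ask"`, or `"deny"`. Event payloads are left out.

```python
# Hypothetical custom tool definition.
lookup_order = {
    "type": "custom",
    "name": "lookup_order",
    "description": "Look up the shipping status of an order by its ID.",
    "input_schema": {
        "type": "object",
        "properties": {"order_id": {"type": "string"}},
        "required": ["order_id"],
    },
    "permission_policy": {"type": "always_ask"},
}


def events_to_send(evaluated_permission, user_allows):
    """Return the event types the client sends, in order (hypothetical helper).

    user_allows is a callable that asks the user and returns a bool.
    Assumption: the decision is the string "allow", "ask", or "deny".
    """
    if evaluated_permission == "allow":
        return ["user.custom_tool_result"]
    if evaluated_permission == "ask":
        events = ["user.tool_confirmation"]
        if user_allows():
            # Run the tool only after the call was allowed.
            events.append("user.custom_tool_result")
        return events
    if evaluated_permission == "deny":
        return []  # The server closes the call with an error result.
    raise ValueError(f"unexpected decision: {evaluated_permission!r}")
```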

### Beta Managed Agents Bedrock Execution Identity

- `BetaManagedAgentsBedrockExecutionIdentity = BetaManagedAgentsAWSRoleExecutionIdentity`

  The IAM role that a session runs as, in the form returned in API responses.

  - `BetaManagedAgentsAWSRoleExecutionIdentity object`

    An AWS IAM role principal as returned in API responses.

    - `type: "aws_role"`

    - `role_arn: string`

      The IAM role's ARN.

### Beta Managed Agents Bedrock Execution Identity Params

- `BetaManagedAgentsBedrockExecutionIdentityParams = BetaManagedAgentsAWSRoleExecutionIdentityParams`

  An IAM role that a session runs as on Amazon Bedrock.

  - `BetaManagedAgentsAWSRoleExecutionIdentityParams object`

    An AWS IAM role principal.

    - `type: "aws_role"`

    - `role_arn: string`

      The IAM role's ARN, e.g. "arn:aws:iam::123456789012:role/my-agent-runner". Maximum 2048 characters.

      maxLength: 2048, pattern: ^arn:aws(-[a-z]+)*:iam::[0-9]{12}:role/[\w+=,.@/-]+$
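
The length and pattern constraints on `role_arn` can be checked on the client. A minimal sketch, where `execution_identity` is a hypothetical helper and `\w` is assumed to match ASCII characters only:

```python
import re

# Pattern from the schema; fullmatch replaces the ^ and $ anchors.
# Assumption: \w is ASCII-only, hence re.ASCII.
ROLE_ARN = re.compile(
    r"arn:aws(-[a-z]+)*:iam::[0-9]{12}:role/[\w+=,.@/-]+", re.ASCII
)


def execution_identity(role_arn):
    """Build execution identity params (hypothetical helper)."""
    if len(role_arn) > 2048 or not ROLE_ARN.fullmatch(role_arn):
        raise ValueError(f"not a valid IAM role ARN: {role_arn!r}")
    return {"type": "aws_role", "role_arn": role_arn}


identity = execution_identity("arn:aws:iam::123456789012:role/my-agent-runner")
```

A passing check only confirms the ARN's format, not that the role exists.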

### Beta Managed Agents Bedrock Model Config Params

- `BetaManagedAgentsBedrockModelConfigParams object`

  An object that provides additional configuration control over model use.

  - `id: string`

    The inference profile ID of the model, such as `us.anthropic.claude-sonnet-5-5`.

    minLength: 1, maxLength: 256

  - `effort: optional "low" or "medium" or "high" or 2 more or BetaManagedAgentsEffortLow or BetaManagedAgentsEffortMedium or 3 more or null`

    How hard Claude works on each inference call. Accepts a bare level string (`"high"`) or an object (`{"type": "high"}`). When omitted, the model's default level applies, if the model has one. An agent update that omits this field and sends the stored model ID keeps the stored level, provided the model still accepts that level.

    - `"low"`

      Low effort. Favors latency over reasoning depth.

    - `"medium"`

      Medium effort. Balances latency and reasoning depth.

    - `"high"`

      High effort. Favors reasoning depth.

    - `"xhigh"`

      Extra-high effort. Not all models accept this level.

    - `"max"`

      Maximum effort. Favors reasoning depth over latency.

    - `BetaManagedAgentsEffortLow object`

      Low effort. Favors latency over reasoning depth.

      - `type: "low"`

    - `BetaManagedAgentsEffortMedium object`

      Medium effort. Balances latency and reasoning depth.

      - `type: "medium"`

    - `BetaManagedAgentsEffortHigh object`

      High effort. Favors reasoning depth.

      - `type: "high"`

    - `BetaManagedAgentsEffortXHigh object`

      Extra-high effort. Not all models accept this level.

      - `type: "xhigh"`

    - `BetaManagedAgentsEffortMax object`

      Maximum effort. Favors reasoning depth over latency.

      - `type: "max"`
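
Because `effort` accepts both a string and an object, client code may want to normalize the two forms. A small sketch, where `effort_level` is a hypothetical helper that does not check whether a given model accepts the level:

```python
EFFORT_LEVELS = ("low", "medium", "high", "xhigh", "max")


def effort_level(model_config):
    """Return the effort level name, or None if unset (hypothetical helper)."""
    effort = model_config.get("effort")
    if effort is None:
        return None  # No explicit level was sent.
    level = effort["type"] if isinstance(effort, dict) else effort
    if level not in EFFORT_LEVELS:
        raise ValueError(f"unknown effort level: {level!r}")
    return level


# Two ways to request the same level.
short_form = {"id": "us.anthropic.claude-sonnet-5-5", "effort": "high"}
object_form = {"id": "us.anthropic.claude-sonnet-5-5", "effort": {"type": "high"}}
```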

### Beta Managed Agents Bedrock Multiagent

- `BetaManagedAgentsBedrockMultiagent = BetaManagedAgentsBedrockMultiagentCoordinator`

  Resolved multiagent orchestration configuration as returned on an `agent` on Amazon Bedrock.

  - `BetaManagedAgentsBedrockMultiagentCoordinator object`

    Resolved coordinator topology with a concrete agent roster.

    - `type: "coordinator"`

    - `agents: array of BetaManagedAgentsBedrockMultiagentRosterEntry`

      Agents the coordinator may spawn as session threads, each resolved to a specific version.

      - `BetaManagedAgentsAgentReference object`

        A resolved agent reference with a concrete version.

        - `type: "agent"`

        - `id: string`

        - `version: number`

          format: int32

### Beta Managed Agents Bedrock Multiagent Coordinator

- `BetaManagedAgentsBedrockMultiagentCoordinator object`

  Resolved coordinator topology with a concrete agent roster.

  - `type: "coordinator"`

  - `agents: array of BetaManagedAgentsBedrockMultiagentRosterEntry`

    Agents the coordinator may spawn as session threads, each resolved to a specific version.

    - `BetaManagedAgentsAgentReference object`

      A resolved agent reference with a concrete version.

      - `type: "agent"`

      - `id: string`

      - `version: number`

        format: int32

### Beta Managed Agents Bedrock Multiagent Coordinator Params

- `BetaManagedAgentsBedrockMultiagentCoordinatorParams object`

  A coordinator topology: the session's primary thread orchestrates work by spawning session threads, each running an agent drawn from the `agents` roster.

  - `type: "coordinator"`

  - `agents: array of BetaManagedAgentsBedrockMultiagentRosterEntryParams`

    Agents the coordinator may spawn as session threads. 1–20 entries. Each entry is an agent ID string, a versioned reference (an object with `type: "agent"`, `id`, and `version`), or `{"type":"self"}` to allow recursive self-invocation. Entries must reference distinct agents (after resolving `self` and string forms), and at most one entry can be `self`. No two entries can reference agents with the same name, compared case-insensitively. Referenced agents must exist, must not be archived, and must not themselves have `multiagent` set (depth limit 1).

    - `string`

    - `BetaManagedAgentsAgentParams object`

      Specification for an agent. Provide a specific `version`, or use the short form `agent="agent_id"` for the most recent version.

      - `type: "agent"`

      - `id: string`

        The `agent` ID.

        minLength: 1, maxLength: 128

      - `version: optional number`

        The specific `agent` version to use. Omit to use the latest version. Must be at least 1 if specified.

        format: int32

    - `BetaManagedAgentsMultiagentSelfParams object`

      Sentinel roster entry meaning "the agent that owns this configuration". Resolved server-side to a concrete agent reference.

      - `type: "self"`
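
The roster rules can be sketched as a client-side check over the three entry forms. `check_roster`, the agent IDs, and the `names` lookup are hypothetical. It does not check that agents exist, are not archived, or respect the depth limit.

```python
def check_roster(entries, owner_id, names):
    """Resolve roster entries to agent IDs and check them (hypothetical helper).

    names maps each agent ID to that agent's name.
    """
    if not 1 <= len(entries) <= 20:
        raise ValueError("a roster needs 1 to 20 entries")
    ids, self_count = [], 0
    for entry in entries:
        if isinstance(entry, str):
            ids.append(entry)  # String form: the agent ID itself.
        elif entry["type"] == "self":
            self_count += 1
            ids.append(owner_id)  # "self" resolves to the owning agent.
        else:
            ids.append(entry["id"])
    if self_count > 1:
        raise ValueError("at most one self entry is allowed")
    # Entries must reference distinct agents after resolving self and string forms.
    if len(set(ids)) != len(ids):
        raise ValueError("entries must reference distinct agents")
    folded = [names[agent_id].casefold() for agent_id in ids]
    if len(set(folded)) != len(folded):
        raise ValueError("agent names must differ, ignoring case")
    return ids


# Placeholder IDs and names.
multiagent = {
    "type": "coordinator",
    "agents": [
        "agent_a",
        {"type": "agent", "id": "agent_b", "version": 3},
        {"type": "self"},
    ],
}
names = {"agent_a": "Researcher", "agent_b": "Writer", "agent_owner": "Lead"}
resolved_ids = check_roster(multiagent["agents"], "agent_owner", names)
```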

### Beta Managed Agents Bedrock Multiagent Params

- `BetaManagedAgentsBedrockMultiagentParams = BetaManagedAgentsBedrockMultiagentCoordinatorParams`

  Multiagent orchestration configuration for an `agent` on Amazon Bedrock.

  - `BetaManagedAgentsBedrockMultiagentCoordinatorParams object`

    A coordinator topology: the session's primary thread orchestrates work by spawning session threads, each running an agent drawn from the `agents` roster.

    - `type: "coordinator"`

    - `agents: array of BetaManagedAgentsBedrockMultiagentRosterEntryParams`

      Agents the coordinator may spawn as session threads. 1–20 entries. Each entry is an agent ID string, a versioned reference (an object with `type: "agent"`, `id`, and `version`), or `{"type":"self"}` to allow recursive self-invocation. Entries must reference distinct agents (after resolving `self` and string forms), and at most one entry can be `self`. No two entries can reference agents with the same name, compared case-insensitively. Referenced agents must exist, must not be archived, and must not themselves have `multiagent` set (depth limit 1).

      - `string`

      - `BetaManagedAgentsAgentParams object`

        Specification for an agent. Provide a specific `version`, or use the short form `agent="agent_id"` for the most recent version.

        - `type: "agent"`

        - `id: string`

          The `agent` ID.

          minLength: 1, maxLength: 128

        - `version: optional number`

          The specific `agent` version to use. Omit to use the latest version. Must be at least 1 if specified.

          format: int32

      - `BetaManagedAgentsMultiagentSelfParams object`

        Sentinel roster entry meaning "the agent that owns this configuration". Resolved server-side to a concrete agent reference.

        - `type: "self"`

### Beta Managed Agents Bedrock Multiagent Roster Entry

- `BetaManagedAgentsBedrockMultiagentRosterEntry = BetaManagedAgentsAgentReference`

  A resolved multiagent roster entry.

  - `BetaManagedAgentsAgentReference object`

    A resolved agent reference with a concrete version.

    - `type: "agent"`

    - `id: string`

    - `version: number`

      format: int32

### Beta Managed Agents Bedrock Multiagent Roster Entry Params

- `BetaManagedAgentsBedrockMultiagentRosterEntryParams = string or BetaManagedAgentsAgentParams or BetaManagedAgentsMultiagentSelfParams`

  An entry in a multiagent roster: an agent ID string, a versioned agent reference, or `self`.

  - `string`

  - `BetaManagedAgentsAgentParams object`

    Specification for an agent. Provide a specific `version`, or use the short form `agent="agent_id"` for the most recent version.

    - `type: "agent"`

    - `id: string`

      The `agent` ID.

      minLength: 1, maxLength: 128

    - `version: optional number`

      The specific `agent` version to use. Omit to use the latest version. Must be at least 1 if specified.

      format: int32

  - `BetaManagedAgentsMultiagentSelfParams object`

    Sentinel roster entry meaning "the agent that owns this configuration". Resolved server-side to a concrete agent reference.

    - `type: "self"`

### Beta Managed Agents Caller Identity

- `BetaManagedAgentsCallerIdentity = BetaManagedAgentsPersonActor or BetaManagedAgentsRoleActor or BetaManagedAgentsIAMUserActor or BetaManagedAgentsRootUserActor`

  The caller that made a request: a person, an IAM role, an IAM user, or an AWS account's root user. Treat an unrecognized `type` as an unknown caller.

  - `BetaManagedAgentsPersonActor object`

    A person who signed in through an identity provider.

    - `type: "person_actor"`

    - `issuer: string`

      The person's identity provider.

      maxLength: 512

    - `subject: string`

      The person's subject at that identity provider.

      maxLength: 1024

  - `BetaManagedAgentsRoleActor object`

    An IAM role.

    - `type: "role_actor"`

    - `arn: string`

      The IAM role's ARN.

      maxLength: 768

    - `role_id: string`

      The IAM role's unique ID.

      maxLength: 128

  - `BetaManagedAgentsIAMUserActor object`

    An IAM user.

    - `type: "iam_user_actor"`

    - `arn: string`

      The IAM user's ARN at the time of the request. Renaming the user changes its ARN but not its ID.

      maxLength: 768

    - `iam_user_id: string`

      The IAM user's unique ID.

      maxLength: 128

  - `BetaManagedAgentsRootUserActor object`

    The root user of an AWS account.

    - `type: "root_user_actor"`

    - `arn: string`

      The root user's ARN.

      maxLength: 768
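
One way to consume this union is to branch on `type` and fall back for unrecognized values. In this sketch, `caller_key` is a hypothetical helper that builds a key for grouping requests by caller, and the sample values are placeholders.

```python
def caller_key(caller):
    """Return a tuple that identifies the caller (hypothetical helper)."""
    kind = caller.get("type")
    if kind == "person_actor":
        # The subject is scoped to its identity provider, so keep both.
        return (kind, caller["issuer"], caller["subject"])
    if kind == "role_actor":
        return (kind, caller["role_id"])
    if kind == "iam_user_actor":
        # The ID survives a rename; the ARN does not.
        return (kind, caller["iam_user_id"])
    if kind == "root_user_actor":
        return (kind, caller["arn"])
    return ("unknown",)  # Unrecognized types are unknown callers.


# Placeholder values.
user = {
    "type": "iam_user_actor",
    "arn": "arn:aws:iam::123456789012:user/alice",
    "iam_user_id": "EXAMPLE_USER_ID",
}
```

Keying IAM users on `iam_user_id` rather than `arn` keeps the key stable when a user is renamed.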

### Beta Managed Agents Gateway MCP Server

- `BetaManagedAgentsGatewayMCPServer = BetaManagedAgentsAWSAgentCoreGatewayMCPServer`

  MCP server connection through a gateway as returned in API responses.

  - `BetaManagedAgentsAWSAgentCoreGatewayMCPServer object`

    MCP server connection through an Amazon Bedrock AgentCore gateway as returned in API responses.

    - `type: "aws_agentcore_gateway"`

    - `gateway_arn: string`

      ARN of the gateway.

    - `name: string`

      Unique name of this server, referenced by `mcp_toolset` configurations.

### Beta Managed Agents Gateway MCP Server Params

- `BetaManagedAgentsGatewayMCPServerParams = BetaManagedAgentsAWSAgentCoreGatewayMCPServerParams`

  MCP server connection through a gateway.

  - `BetaManagedAgentsAWSAgentCoreGatewayMCPServerParams object`

    MCP server connection through an Amazon Bedrock AgentCore gateway.

    - `type: "aws_agentcore_gateway"`

    - `gateway_arn: string`

      ARN of the gateway. Each of an agent's servers must name a different gateway.

      minLength: 1, maxLength: 2048, pattern: ^arn:aws:bedrock-agentcore:[a-z]{2}(-[a-z]+)+-[0-9]:[0-9]{12}:gateway/([0-9a-z]-?){1,48}-[0-9a-z]{10}$

    - `name: string`

      Unique name for this server, referenced by `mcp_toolset` configurations. 1-255 characters.

      minLength: 1, maxLength: 255
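
A gateway server and an `mcp_toolset` entry are linked through the server's `name`. This sketch shows that link and a basic consistency check. The ARN, server name, and tool name are placeholders, and `check_mcp_links` is a hypothetical helper.

```python
import re

# Pattern from the schema; fullmatch replaces the ^ and $ anchors.
GATEWAY_ARN = re.compile(
    r"arn:aws:bedrock-agentcore:[a-z]{2}(-[a-z]+)+-[0-9]:[0-9]{12}"
    r":gateway/([0-9a-z]-?){1,48}-[0-9a-z]{10}"
)

# Placeholder server and toolset.
mcp_servers = [
    {
        "type": "aws_agentcore_gateway",
        "name": "orders",
        "gateway_arn": "arn:aws:bedrock-agentcore:us-east-1:123456789012"
        ":gateway/orders-abcdef1234",
    }
]
toolsets = [
    {
        "type": "mcp_toolset",
        "mcp_server_name": "orders",  # Must match a server name.
        "default_config": {"permission_policy": {"type": "always_ask"}},
        "configs": [{"name": "cancel_order", "enabled": False}],
    }
]


def check_mcp_links(servers, toolsets):
    """Check ARNs, uniqueness, and name references (hypothetical helper)."""
    arns = [server["gateway_arn"] for server in servers]
    names = [server["name"] for server in servers]
    return (
        all(GATEWAY_ARN.fullmatch(arn) for arn in arns)
        and len(set(arns)) == len(arns)  # A different gateway per server.
        and len(set(names)) == len(names)  # Unique server names.
        and all(t["mcp_server_name"] in names for t in toolsets)
    )
```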

### Beta Managed Agents IAM User Actor

- `BetaManagedAgentsIAMUserActor object`

  An IAM user.

  - `type: "iam_user_actor"`

  - `arn: string`

    The IAM user's ARN at the time of the request. Renaming the user changes its ARN but not its ID.

    maxLength: 768

  - `iam_user_id: string`

    The IAM user's unique ID.

    maxLength: 128

### Beta Managed Agents Memory Tool Config

- `BetaManagedAgentsMemoryToolConfig object`

  Configuration for a specific memory tool, with every default filled in.

  - `type: BetaManagedAgentsMemoryToolName`

    The same value as `name`.

    - `"memory_list"`

    - `"memory_read"`

    - `"memory_search"`

    - `"memory_write"`

    - `"memory_str_replace"`

    - `"memory_append"`

    - `"memory_delete"`

  - `enabled: boolean`

  - `name: BetaManagedAgentsMemoryToolName`

    Memory tool identifier. `memory_list`, `memory_read`, and `memory_search` read from memory stores; `memory_write`, `memory_str_replace`, `memory_append`, and `memory_delete` write to them.

  - `permission_policy: BetaManagedAgentsAlwaysAllowPolicy or BetaManagedAgentsAlwaysAskPolicy or BetaManagedAgentsAutoPolicy`

    Permission policy for tool execution.

    - `BetaManagedAgentsAlwaysAllowPolicy object`

      Tool calls are automatically approved without user confirmation.

      - `type: "always_allow"`

    - `BetaManagedAgentsAlwaysAskPolicy object`

      Tool calls require user confirmation before execution.

      - `type: "always_ask"`

    - `BetaManagedAgentsAutoPolicy object`

      The server decides each tool call individually. Based on the tool, its input, and the session content so far, it judges whether the call is safe to execute or high-risk: a safe call evaluates to allow, and a high-risk call evaluates to deny. If the server cannot reach a judgment, the call evaluates to ask or, for some causes, to deny (for example, when the organization is out of credits or has reached a spend limit).

      - `type: "auto"`

### Beta Managed Agents Memory Tool Config Params

- `BetaManagedAgentsMemoryToolConfigParams object`

  Configuration override for a specific memory tool.

  - `type: optional BetaManagedAgentsMemoryToolName`

    Optional. Must equal `name`.

    - `"memory_list"`

    - `"memory_read"`

    - `"memory_search"`

    - `"memory_write"`

    - `"memory_str_replace"`

    - `"memory_append"`

    - `"memory_delete"`

  - `name: BetaManagedAgentsMemoryToolName`

    The memory tool this entry configures. At most one entry per tool.

  - `enabled: optional boolean or null`

    Whether this tool is enabled and available to Claude. Overrides the `default_config` setting.

  - `permission_policy: optional BetaManagedAgentsAlwaysAllowPolicy or BetaManagedAgentsAlwaysAskPolicy or BetaManagedAgentsAutoPolicy or null`

    Permission policy for this tool. Overrides the `default_config` setting.

    - `BetaManagedAgentsAlwaysAllowPolicy object`

      Tool calls are automatically approved without user confirmation.

      - `type: "always_allow"`

    - `BetaManagedAgentsAlwaysAskPolicy object`

      Tool calls require user confirmation before execution.

      - `type: "always_ask"`

    - `BetaManagedAgentsAutoPolicy object`

      The server decides each tool call individually. Based on the tool, its input, and the session content so far, it judges whether the call is safe to execute or high-risk: a safe call evaluates to allow, and a high-risk call evaluates to deny. If the server cannot reach a judgment, the call evaluates to ask or, for some causes, to deny (for example, when the organization is out of credits or has reached a spend limit).

      - `type: "auto"`
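
Two rules apply to a list of these overrides: `type`, when present, must equal `name`, and each tool can have at most one entry. A minimal sketch of both checks, where `check_memory_configs` is a hypothetical helper and the entries are sample values:

```python
def check_memory_configs(configs):
    """Raise if a memory tool override breaks a rule (hypothetical helper)."""
    seen = set()
    for entry in configs:
        name = entry["name"]
        # type is optional, so only compare it when it is present.
        if "type" in entry and entry["type"] != name:
            raise ValueError(f"type must equal name for {name!r}")
        if name in seen:
            raise ValueError(f"more than one entry for {name!r}")
        seen.add(name)
    return configs


# Sample overrides.
configs = check_memory_configs([
    {"name": "memory_delete", "enabled": False},
    {
        "type": "memory_write",
        "name": "memory_write",
        "permission_policy": {"type": "always_ask"},
    },
])
```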

### Beta Managed Agents Memory Tool Name

- `BetaManagedAgentsMemoryToolName = "memory_list" or "memory_read" or "memory_search" or 4 more`

  Memory tool identifier. `memory_list`, `memory_read`, and `memory_search` read from memory stores; `memory_write`, `memory_str_replace`, `memory_append`, and `memory_delete` write to them.

  - `"memory_list"`

  - `"memory_read"`

  - `"memory_search"`

  - `"memory_write"`

  - `"memory_str_replace"`

  - `"memory_append"`

  - `"memory_delete"`
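
The split between reading and writing tools can drive per-tool overrides. As one possible setup, this sketch leaves the reading tools on the toolset defaults and requires confirmation for every writing tool. The constant and variable names are illustrative.

```python
# Illustrative constants grouping the memory tool names.
READ_TOOLS = ("memory_list", "memory_read", "memory_search")
WRITE_TOOLS = ("memory_write", "memory_str_replace", "memory_append", "memory_delete")

memory_toolset = {
    "type": "memory_toolset_20261030",
    # Only writing tools get an override; reading tools keep the defaults.
    "configs": [
        {"name": name, "permission_policy": {"type": "always_ask"}}
        for name in WRITE_TOOLS
    ],
}
```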

### Beta Managed Agents Memory Toolset20261030

- `BetaManagedAgentsMemoryToolset20261030 object`

  The memory toolset of an agent, with every default filled in.

  - `type: "memory_toolset_20261030"`

  - `configs: array of BetaManagedAgentsMemoryToolConfig`

    The entries the request sent, in the order it sent them. Empty if it sent none.

    - `type: BetaManagedAgentsMemoryToolName`

      The same value as `name`.

      - `"memory_list"`

      - `"memory_read"`

      - `"memory_search"`

      - `"memory_write"`

      - `"memory_str_replace"`

      - `"memory_append"`

      - `"memory_delete"`

    - `enabled: boolean`

    - `name: BetaManagedAgentsMemoryToolName`

      Memory tool identifier. `memory_list`, `memory_read`, and `memory_search` read from memory stores; `memory_write`, `memory_str_replace`, `memory_append`, and `memory_delete` write to them.

    - `permission_policy: BetaManagedAgentsAlwaysAllowPolicy or BetaManagedAgentsAlwaysAskPolicy or BetaManagedAgentsAutoPolicy`

      Permission policy for tool execution.

      - `BetaManagedAgentsAlwaysAllowPolicy object`

        Tool calls are automatically approved without user confirmation.

        - `type: "always_allow"`

      - `BetaManagedAgentsAlwaysAskPolicy object`

        Tool calls require user confirmation before execution.

        - `type: "always_ask"`

      - `BetaManagedAgentsAutoPolicy object`

        The server decides each tool call individually. Based on the tool, its input, and the session content so far, it judges whether the call is safe to execute or high-risk: a safe call evaluates to allow, and a high-risk call evaluates to deny. If the server cannot reach a judgment, the call evaluates to ask or, for some causes, to deny (for example, when the organization is out of credits or has reached a spend limit).

        - `type: "auto"`

  - `default_config: BetaManagedAgentsAgentToolsetDefaultConfig`

    Resolved default configuration for agent tools.

    - `enabled: boolean`

    - `permission_policy: BetaManagedAgentsAlwaysAllowPolicy or BetaManagedAgentsAlwaysAskPolicy or BetaManagedAgentsAutoPolicy`

      Permission policy for tool execution.

      - `BetaManagedAgentsAlwaysAllowPolicy object`

        Tool calls are automatically approved without user confirmation.

      - `BetaManagedAgentsAlwaysAskPolicy object`

        Tool calls require user confirmation before execution.

      - `BetaManagedAgentsAutoPolicy object`

        The server decides each tool call individually. Based on the tool, its input, and the session content so far, it judges whether the call is safe to execute or high-risk: a safe call evaluates to allow, and a high-risk call evaluates to deny. If the server cannot reach a judgment, the call evaluates to ask or, for some causes, to deny (for example, when the organization is out of credits or has reached a spend limit).
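
To show what "every default filled in" could look like, this sketch maps request params to the resolved shape. It approximates the described behavior and is not the server's implementation. `resolve_memory_toolset` and `pick` are hypothetical. `default_config` applies to all tools in the set, and a per-tool field overrides it.

```python
def pick(value, fallback):
    """Return value unless it is None (hypothetical helper)."""
    return fallback if value is None else value


def resolve_memory_toolset(params):
    """Approximate the resolved toolset from params (hypothetical helper)."""
    sent = params.get("default_config") or {}
    default = {
        "enabled": pick(sent.get("enabled"), True),
        "permission_policy": pick(
            sent.get("permission_policy"), {"type": "always_allow"}
        ),
    }
    # Keep only the entries that were sent, in their original order.
    # A per-tool field overrides the default_config setting.
    configs = [
        {
            "type": entry["name"],  # Same value as name.
            "name": entry["name"],
            "enabled": pick(entry.get("enabled"), default["enabled"]),
            "permission_policy": pick(
                entry.get("permission_policy"), default["permission_policy"]
            ),
        }
        for entry in params.get("configs") or []
    ]
    return {"type": params["type"], "configs": configs, "default_config": default}


resolved = resolve_memory_toolset({
    "type": "memory_toolset_20261030",
    "configs": [{"name": "memory_delete", "enabled": False}],
})
```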

### Beta Managed Agents Memory Toolset20261030 Params

- `BetaManagedAgentsMemoryToolset20261030Params object`

  Gives an agent the memory tools, through which it reads and writes the memory stores attached to its session. An entry with `type` alone enables every memory tool with `always_allow`.

  A thread is offered a memory tool only if its own agent's entry enables it and the session has a `memory_store` resource. A tool that writes also needs a store attached as `read_write`.

  - `type: "memory_toolset_20261030"`

  - `configs: optional array of BetaManagedAgentsMemoryToolConfigParams or null`

    Per-tool configuration overrides. Null is treated as an empty array.

    - `type: optional BetaManagedAgentsMemoryToolName`

      Optional. Must equal `name`.

      - `"memory_list"`

      - `"memory_read"`

      - `"memory_search"`

      - `"memory_write"`

      - `"memory_str_replace"`

      - `"memory_append"`

      - `"memory_delete"`

    - `name: BetaManagedAgentsMemoryToolName`

      The memory tool this entry configures. At most one entry per tool.

    - `enabled: optional boolean or null`

      Whether this tool is enabled and available to Claude. Overrides the `default_config` setting.

    - `permission_policy: optional BetaManagedAgentsAlwaysAllowPolicy or BetaManagedAgentsAlwaysAskPolicy or BetaManagedAgentsAutoPolicy or null`

      Permission policy for this tool. Overrides the `default_config` setting.

      - `BetaManagedAgentsAlwaysAllowPolicy object`

        Tool calls are automatically approved without user confirmation.

        - `type: "always_allow"`

      - `BetaManagedAgentsAlwaysAskPolicy object`

        Tool calls require user confirmation before execution.

        - `type: "always_ask"`

      - `BetaManagedAgentsAutoPolicy object`

        The server decides each tool call individually. Based on the tool, its input, and the session content so far, it judges whether the call is safe to execute or high-risk, then allows safe calls and denies high-risk ones. If the server cannot reach a judgment, the call evaluates to ask. For some causes, such as the organization being out of credits or having reached a spend limit, it evaluates to deny instead.

        - `type: "auto"`

  - `default_config: optional BetaManagedAgentsAgentToolsetDefaultConfigParams or null`

    Default configuration applied to all tools in this set. By default, `enabled` is `true` and `permission_policy` is `always_allow`.

    - `enabled: optional boolean or null`

      Whether tools are enabled and available to Claude by default. Defaults to `true` if not specified.

    - `permission_policy: optional BetaManagedAgentsAlwaysAllowPolicy or BetaManagedAgentsAlwaysAskPolicy or BetaManagedAgentsAutoPolicy or null`

      Default permission policy for tools. Controls whether tool calls are auto-approved or require confirmation.

      - `BetaManagedAgentsAlwaysAllowPolicy object`

        Tool calls are automatically approved without user confirmation.

      - `BetaManagedAgentsAlwaysAskPolicy object`

        Tool calls require user confirmation before execution.

      - `BetaManagedAgentsAutoPolicy object`

        The server decides each tool call individually. Based on the tool, its input, and the session content so far, it judges whether the call is safe to execute or high-risk, then allows safe calls and denies high-risk ones. If the server cannot reach a judgment, the call evaluates to ask. For some causes, such as the organization being out of credits or having reached a spend limit, it evaluates to deny instead.
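
The following minimal sketch shows how `default_config` and `configs` combine in one memory toolset entry. The field names and values come from the schema above. The `MEMORY_TOOLSET` variable name is hypothetical, and the choice of overrides is only an illustration.

```bash
# MEMORY_TOOLSET is a hypothetical variable name.
# default_config enables every memory tool with always_allow;
# each entry in configs overrides that default for one tool.
MEMORY_TOOLSET=$(cat <<'EOF'
{
  "type": "memory_toolset_20261030",
  "default_config": {
    "enabled": true,
    "permission_policy": { "type": "always_allow" }
  },
  "configs": [
    { "name": "memory_write", "permission_policy": { "type": "always_ask" } },
    { "name": "memory_delete", "enabled": false }
  ]
}
EOF
)

printf '%s\n' "$MEMORY_TOOLSET"
```

With this entry, `memory_write` calls should wait for user confirmation, `memory_delete` should not be offered, and the other five tools keep the defaults.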

### Beta Managed Agents Person Actor

- `BetaManagedAgentsPersonActor object`

  A person who signed in through an identity provider.

  - `type: "person_actor"`

  - `issuer: string`

    The person's identity provider.

    maxLength: 512

  - `subject: string`

    The person's subject at that identity provider.

    maxLength: 1024

### Beta Managed Agents Role Actor

- `BetaManagedAgentsRoleActor object`

  An IAM role.

  - `type: "role_actor"`

  - `arn: string`

    The IAM role's ARN.

    maxLength: 768

  - `role_id: string`

    The IAM role's unique ID.

    maxLength: 128

### Beta Managed Agents Root User Actor

- `BetaManagedAgentsRootUserActor object`

  The root user of an AWS account.

  - `type: "root_user_actor"`

  - `arn: string`

    The root user's ARN.

    maxLength: 768

### Beta Managed Agents S3 Mount Skill

- `BetaManagedAgentsS3MountSkill object`

  An S3 folder that contains skills, as returned in API responses.

  - `type: "s3_mount"`

  - `mount_path: string`

    Where the folder is mounted in the sandbox.

  - `region: string`

    AWS Region of the bucket.

  - `s3_uri: string`

    The S3 folder, with exactly one trailing `/`. `{session_id}` is returned as written.
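
Because responses always carry exactly one trailing `/`, a client that compares a stored `s3_uri` with a returned one may want to normalize its own copy first. This is a minimal sketch, assuming the input has at most one trailing `/`. The `normalize_s3_uri` helper and the `example-bucket` name are hypothetical.

```bash
# Hypothetical helper: drop one trailing "/" if present, then add exactly one.
# Assumes the input has at most one trailing "/".
normalize_s3_uri() {
  printf '%s/\n' "${1%/}"
}

# example-bucket is a placeholder bucket name.
normalize_s3_uri 's3://example-bucket/skills'                # s3://example-bucket/skills/
normalize_s3_uri 's3://example-bucket/skills/{session_id}/'  # s3://example-bucket/skills/{session_id}/
```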

### Beta Managed Agents S3 Mount Skill Params

- `BetaManagedAgentsS3MountSkillParams object`

  An S3 folder that contains skills. It is mounted read-only at `mount_path` each time the session's sandbox starts. If S3 folders and files are not turned on for your account, any request that names this entry fails with a 400 error. Ask your AWS contact to turn them on.

  The session's `environment_id` must name an AgentCore Runtime on platform version V2, or an endpoint of one, and that runtime's image must be able to mount S3 folders (the Claude Managed Agents for Amazon Bedrock guide shows how to build one). Otherwise, either the create-session request fails with a 400 error or every start of the sandbox fails with `s3_mount_error`.

  The session's agent must have the `read` tool enabled. The sandbox's execution role, which is not the role in `execution_identity`, must be able to list and read the folder.

  - `type: "s3_mount"`

  - `mount_path: string`

    Where the folder is mounted in the sandbox: a path under `/mnt/` made of letters, digits, `.`, `_`, `-`, and `/`, with no empty, `.`, or `..` segment and no trailing `/`. Up to 1024 characters in total, and up to 255 characters in each segment. A segment is the text between two `/` characters, or the text after the last `/`. The path cannot be `/mnt/workspace`, `/mnt/memory`, or anything under either.

    maxLength: 1024, pattern: ^/mnt(/[A-Za-z0-9._-]+)+$

  - `region: string`

    AWS Region of the bucket, such as `us-east-1`.

    minLength: 1, maxLength: 32, pattern: ^[a-z]{2}(-[a-z]+)+-[0-9]+$

  - `s3_uri: string`

    The S3 folder, as `s3://bucket/folder/` with one or more folder names. Up to 1024 characters, counted after any `{session_id}` is filled in. The bucket must be a general purpose bucket. Use the bucket's name, not an access point alias. A folder name can be the template variable `{session_id}`. Send it exactly as written: the service replaces it with each session's own ID when that session is created.

    maxLength: 1024, pattern: ^s3://[a-z0-9][a-z0-9.-]{1,61}[a-z0-9](/(\{session_id\}|[A-Za-z0-9][A-Za-z0-9._-]{0,254}))+/?$
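
The `mount_path` pattern alone does not cover every rule above: it still accepts `.` and `..` segments and the reserved paths. The sketch below checks all three fields on the client before building the entry. The helper names, `example-bucket`, and the sample session ID are hypothetical, and the service may apply checks that this sketch cannot, such as the bucket type.

```bash
# All helper names here are hypothetical.
# Succeeds if $1 is a single line that matches the extended regex in $2.
matches() {
  [ "$(printf '%s' "$1" | wc -l)" -eq 0 ] &&
    printf '%s\n' "$1" | LC_ALL=C grep -Eq "$2"
}

valid_mount_path() {
  [ "${#1}" -le 1024 ] || return 1
  # Allowed characters, 1 to 255 per segment, no trailing "/".
  matches "$1" '^/mnt(/[A-Za-z0-9._-]{1,255})+$' || return 1
  # Appending "/" lets one pattern cover a path and everything under it.
  case "$1/" in
    */./* | */../* | /mnt/workspace/* | /mnt/memory/*) return 1 ;;
  esac
  return 0
}

valid_region() {
  [ "${#1}" -le 32 ] && matches "$1" '^[a-z]{2}(-[a-z]+)+-[0-9]+$'
}

# $2 is a sample session ID (assumed), used only to estimate the filled-in length.
valid_s3_uri() {
  matches "$1" '^s3://[a-z0-9][a-z0-9.-]{1,61}[a-z0-9](/([{]session_id[}]|[A-Za-z0-9][A-Za-z0-9._-]{0,254}))+/?$' || return 1
  filled=$(printf '%s' "$1" | sed "s/{session_id}/$2/g")
  [ "${#1}" -le 1024 ] && [ "${#filled}" -le 1024 ]
}

mount_path='/mnt/skills'
region='us-east-1'
s3_uri='s3://example-bucket/skills/{session_id}/'  # placeholder bucket

if valid_mount_path "$mount_path" && valid_region "$region" &&
  valid_s3_uri "$s3_uri" 'example-session-id'; then
  # Values that pass these checks contain nothing that needs JSON escaping.
  printf '{"type":"s3_mount","mount_path":"%s","region":"%s","s3_uri":"%s"}\n' \
    "$mount_path" "$region" "$s3_uri"
fi
```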

### Beta Managed Agents Sandbox Path Skill

- `BetaManagedAgentsSandboxPathSkill object`

  A folder in the session's sandbox that contains skills, as returned in API responses.

  - `type: "sandbox_path"`

  - `path: string`

    Absolute path of the folder.

### Beta Managed Agents Sandbox Path Skill Params

- `BetaManagedAgentsSandboxPathSkillParams object`

  A folder in the session's sandbox that contains skills. The session's agent must have the `read` tool enabled.

  - `type: "sandbox_path"`

  - `path: string`

    Absolute path of the folder. Up to 1024 printable ASCII characters, with no `..` segment and no template variable. The path cannot be `/mnt/memory` or anything under it, because sessions write there.

    minLength: 1, maxLength: 1024, pattern: ^/[\x20-\x7E]*$
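
A minimal sketch of checking a `path` against these rules and building the entry. The `sandbox_path_entry` helper and the sample path are hypothetical. It rejects the `{session_id}` template variable, and it compares the path as written, without resolving forms such as `/mnt/./memory`.

```bash
# Hypothetical helper: prints a sandbox_path entry, or fails if the path is invalid.
sandbox_path_entry() {
  [ "${#1}" -le 1024 ] || return 1
  # Reject embedded newlines, because grep tests each line separately.
  [ "$(printf '%s' "$1" | wc -l)" -eq 0 ] || return 1
  # Absolute path of printable ASCII (space through "~").
  printf '%s\n' "$1" | LC_ALL=C grep -Eq '^/[ -~]*$' || return 1
  # Reject ".." segments, /mnt/memory, and the {session_id} template variable.
  case "$1/" in
    */../* | /mnt/memory/* | *'{session_id}'*) return 1 ;;
  esac
  # Printable ASCII includes " and \, so escape both for JSON.
  escaped=$(printf '%s\n' "$1" | sed 's/[\\"]/\\&/g')
  printf '{"type":"sandbox_path","path":"%s"}\n' "$escaped"
}

# /opt/skills is a placeholder path.
sandbox_path_entry '/opt/skills'  # {"type":"sandbox_path","path":"/opt/skills"}
```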

### Beta Managed Agents Sandbox Skill

- `BetaManagedAgentsSandboxSkill = BetaManagedAgentsSandboxPathSkill or BetaManagedAgentsS3MountSkill`

  A folder of skills for the session's sandbox, as returned in API responses.

  - `BetaManagedAgentsSandboxPathSkill object`

    A folder in the session's sandbox that contains skills, as returned in API responses.

    - `type: "sandbox_path"`

    - `path: string`

      Absolute path of the folder.

  - `BetaManagedAgentsS3MountSkill object`

    An S3 folder that contains skills, as returned in API responses.

    - `type: "s3_mount"`

    - `mount_path: string`

      Where the folder is mounted in the sandbox.

    - `region: string`

      AWS Region of the bucket.

    - `s3_uri: string`

      The S3 folder, with exactly one trailing `/`. `{session_id}` is returned as written.

### Beta Managed Agents Sandbox Skill Params

- `BetaManagedAgentsSandboxSkillParams = BetaManagedAgentsSandboxPathSkillParams or BetaManagedAgentsS3MountSkillParams`

  A folder of skills for the session's sandbox. If the folder holds a `SKILL.md` file, it is one skill. Otherwise, each direct subfolder that holds a `SKILL.md` file is a skill.

  The model gets a list of the skills only if the session's agent has the `bash` tool enabled. The service builds the list by running a fixed command in the sandbox, and it never asks the client to confirm that command. Only the `bash` settings on the session's agent count, and they apply to every agent in that agent's `multiagent` roster.

  The list can be missing if the sandbox is slow to start, or if those settings do not allow it until after the session's first model request. Without the list, the model gets only the folder's path and must find the skills itself.

  - `BetaManagedAgentsSandboxPathSkillParams object`

    A folder in the session's sandbox that contains skills. The session's agent must have the `read` tool enabled.

    - `type: "sandbox_path"`

    - `path: string`

      Absolute path of the folder. Up to 1024 printable ASCII characters, with no `..` segment and no template variable. The path cannot be `/mnt/memory` or anything under it, because sessions write there.

      minLength: 1, maxLength: 1024, pattern: ^/[\x20-\x7E]*$

  - `BetaManagedAgentsS3MountSkillParams object`

    An S3 folder that contains skills. It is mounted read-only at `mount_path` each time the session's sandbox starts. If S3 folders and files are not turned on for your account, any request that names this entry fails with a 400 error. Ask your AWS contact to turn them on.

    The session's `environment_id` must name an AgentCore Runtime on platform version V2, or an endpoint of one, and that runtime's image must be able to mount S3 folders (the Claude Managed Agents for Amazon Bedrock guide shows how to build one). Otherwise, either the create-session request fails with a 400 error or every start of the sandbox fails with `s3_mount_error`.

    The session's agent must have the `read` tool enabled. The sandbox's execution role, which is not the role in `execution_identity`, must be able to list and read the folder.

    - `type: "s3_mount"`

    - `mount_path: string`

      Where the folder is mounted in the sandbox: a path under `/mnt/` made of letters, digits, `.`, `_`, `-`, and `/`, with no empty, `.`, or `..` segment and no trailing `/`. Up to 1024 characters in total, and up to 255 characters in each segment. A segment is the text between two `/` characters, or the text after the last `/`. The path cannot be `/mnt/workspace`, `/mnt/memory`, or anything under either.

      maxLength: 1024, pattern: ^/mnt(/[A-Za-z0-9._-]+)+$

    - `region: string`

      AWS Region of the bucket, such as `us-east-1`.

      minLength: 1, maxLength: 32, pattern: ^[a-z]{2}(-[a-z]+)+-[0-9]+$

    - `s3_uri: string`

      The S3 folder, as `s3://bucket/folder/` with one or more folder names. Up to 1024 characters, counted after any `{session_id}` is filled in. The bucket must be a general purpose bucket. Use the bucket's name, not an access point alias. A folder name can be the template variable `{session_id}`. Send it exactly as written: the service replaces it with each session's own ID when that session is created.

      maxLength: 1024, pattern: ^s3://[a-z0-9][a-z0-9.-]{1,61}[a-z0-9](/(\{session_id\}|[A-Za-z0-9][A-Za-z0-9._-]{0,254}))+/?$
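
To preview which skills a folder would yield, the `SKILL.md` rule for this type can be sketched locally. This is not the fixed command the service runs. The `find_skills` helper and the sample folder names are hypothetical.

```bash
# Hypothetical helper: prints one skill folder per line.
find_skills() {
  dir=${1%/}
  # A SKILL.md at the top level makes the whole folder one skill.
  if [ -f "$dir/SKILL.md" ]; then
    printf '%s\n' "$dir"
    return 0
  fi
  # Otherwise, check direct subfolders only.
  # The extra globs match folder names that start with a dot.
  for sub in "$dir"/*/ "$dir"/.[!.]*/ "$dir"/..?*/; do
    if [ -f "${sub}SKILL.md" ]; then
      printf '%s\n' "${sub%/}"
    fi
  done
}

# Sample layout: "pdf" is a direct subfolder, "nested/deep" is two levels down.
demo=$(mktemp -d)
mkdir -p "$demo/pdf" "$demo/nested/deep"
touch "$demo/pdf/SKILL.md" "$demo/nested/deep/SKILL.md"
find_skills "$demo"  # prints only the path of the "pdf" folder
rm -rf "$demo"
```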

## Agents › Versions

### List Agent Versions

**GET** `/anthropic/v1/agents/{agent_id}/versions`

List Agent Versions

#### Path parameters

- `agent_id: string`

  Agent ID to list versions for.

#### Query parameters

- `limit: optional number`

  Maximum results per page. Default 20, maximum 100.

  format: int32, maximum: 100

- `page: optional string`

  Opaque pagination cursor. Pass the `next_page` value from the previous response.

#### Headers

- `"anthropic-version": optional string`

  The version of the Claude API you want to use.

  Read more about versioning and our version history [here](https://platform.claude.com/docs/en/api/versioning?sdk=http).

- `"anthropic-beta": optional array of AnthropicBeta`

  This endpoint is in beta: requests must send `managed-agents-2026-04-01` in this header.

  - `string`

  - `"computer-use-2024-10-22"`

  - `"computer-use-2025-01-24"`

  - `"output-128k-2025-02-19"`

  - `"mcp-client-2025-04-04"`

  - `"mcp-client-2025-11-20"`

  - `"dev-full-thinking-2025-05-14"`

  - `"interleaved-thinking-2025-05-14"`

  - `"code-execution-2025-05-22"`

  - `"context-1m-2025-08-07"`

  - `"context-management-2025-06-27"`

  - `"model-context-window-exceeded-2025-08-26"`

  - `"fast-mode-2026-02-01"`

  - `"output-300k-2026-03-24"`

  - `"user-profiles-2026-03-24"`

  - `"user-profiles-2026-08-18"`

  - `"user-profiles-2026-09-04"`

  - `"advisor-tool-2026-03-01"`

  - `"managed-agents-2026-04-01"`

  - `"dreaming-2026-04-21"`

  - `"thinking-token-count-2026-05-13"`

  - `"server-side-fallback-2026-06-01"`

  - `"server-side-fallback-2026-07-01"`

  - `"fallback-credit-2026-06-01"`

  - `"fallback-credit-2026-07-01"`

  - `"agent-memory-2026-07-22"`

  - `"mid-conversation-tool-changes-2026-07-01"`

  - `"compact-2026-01-12"`

  - `"computer-use-2025-11-24"`

  - `"mcp-tunnels-2026-06-22"`

  - `"structured-outputs-2025-11-13"`

  - `"task-budgets-2026-03-13"`

  - `"thinking-display-updates-2026-08-18"`

  - `"mid-conversation-output-config-2026-07-01"`

  - `"thinking-binding-controls-2026-08-01"`

  - `"mid-conversation-system-clear-at-2026-08-21"`

  - `"compact-2026-09-04"`

  - `"inline-tools-2026-09-15"`

  - `"mcp-client-2026-09-15"`

  - `"ce-plugins-2026-09-01"`

  - `"spend-limit-reads-2026-09-26"`

  - `"telemetry-destinations-2026-08-11"`

  - `"webhooks-2026-10-07"`

  - `"admin-user-sign-out-2026-10-08"`

  - `"message-threads-2026-08-12"`

  - `"analytics-usage-cost-2026-08-24"`

  - `"experimental-claude-tag-2026-10-21"`

  - `"admin-ip-allowlist-2026-10-22"`

  - `"ce-claude-code-managed-settings-2026-10-06"`

  - `"ce-connectors-2026-09-16"`

  - `"ce-project-tags-2026-10-09"`

  - `"efs-2026-10-01"`

  - `"google-managed-data-controls-2026-09-01"`

  - `"mcp-client-2026-11-21"`

  - `"platform-efs-attestation-2026-11-05"`

  - `"resumption-2026-10-08"`

  - `"thinking-display-titles-2026-12-01"`

  - `"user-profiles-billing-2026-10-01"`

#### Returns

- `data: array of BetaManagedAgentsBedrockAgentListItem`

  Agent versions.

  - `type: "agent"`

  - `id: string`

    Unique identifier of the agent.

    pattern: ^agent_(local_)?01[1-9A-HJ-NP-Za-km-z]{22}$

  - `archived_at: string or null`

    When the agent was archived. Null if not archived.

    format: date-time

  - `created_at: string`

    When version 1 was created. The same on every version.

    format: date-time

  - `model: BetaManagedAgentsBedrockAgentListItemModel`

    Model the agent uses. A list returns only the model's `id`.

    - `id: BetaManagedAgentsModel`

      The model that powers the agent.

      See [models](https://docs.anthropic.com/en/docs/models-overview) for additional details and options.

      - `"claude-opus-5-6"`

        Powerful intelligence for coding, knowledge work, and long-running agents

      - `"claude-sonnet-5-6"`

        Efficient model for coding and agents

      - `"claude-fable-5-2"`

        Built for the most ambitious work in coding, enterprise workflows, and the sciences

      - `"claude-haiku-5-5"`

        Fastest model for high-volume, real-time tasks

      - `"claude-sonnet-5-5"`

        Efficient model for coding and agents

      - `"claude-opus-5-5"`

        Powerful intelligence for coding, knowledge work, and long-running agents

      - `"claude-fable-5-1"`

        Frontier intelligence for ambitious tasks across coding, scientific discovery, and enterprise workflows

      - `"claude-sonnet-5"`

        Efficient model for coding and agents

      - `"claude-fable-5"`

        Next generation of intelligence for the hardest knowledge work and coding problems

      - `"claude-opus-5"`

        Powerful intelligence for long-running agents and coding

      - `"claude-opus-4-8"`

        Powerful intelligence for long-running agents and coding

      - `"claude-opus-4-7"`

        Powerful intelligence for long-running agents and coding

      - `"claude-opus-4-6"`

        Powerful intelligence for long-running agents and coding

      - `"claude-sonnet-4-6"`

        Best combination of speed and intelligence

      - `"claude-haiku-4-5"`

      - `"claude-haiku-4-5-20251001"`

      - `"claude-opus-4-5"`

        **Deprecated**: Will reach end-of-life on January 22, 2027. Please migrate to claude-opus-5-5. Visit https://docs.anthropic.com/en/docs/resources/model-deprecations for more information.

        Powerful intelligence for long-running agents and coding

      - `"claude-opus-4-5-20251101"`

        **Deprecated**: Will reach end-of-life on January 22, 2027. Please migrate to claude-opus-5-5. Visit https://docs.anthropic.com/en/docs/resources/model-deprecations for more information.

        Powerful intelligence for long-running agents and coding

      - `string`

  - `name: string`

    Human-readable name of the agent.

  - `resource_arn: string or null`

    ARN of the agent itself, not of an IAM role. It never changes. Null for an agent that was created without one.

    maxLength: 512

  - `updated_at: string`

    When this version was written.

    format: date-time

  - `version: number`

    The version of the agent that this item shows. In the list of agents, it is the agent's current version. In the list of an agent's versions, each item shows a different version. Starts at 1 and increments when an update changes the agent.

    format: int32

- `next_page: optional string or null`

  Opaque cursor for the next page. Null or omitted when there are no more results.

  pattern: ^page_[A-Za-z0-9_-]+$

#### Example

```bash
curl "https://bedrock.$AWS_REGION.amazonaws.com/anthropic/v1/agents/$AGENT_ID/versions" \
    -H 'anthropic-version: 2026-10-21' \
    -H 'anthropic-beta: managed-agents-2026-04-01' \
    --aws-sigv4 "aws:amz:$AWS_REGION:bedrock" \
    --user "$AWS_ACCESS_KEY_ID:$AWS_SECRET_ACCESS_KEY" \
    -H "x-amz-security-token: $AWS_SESSION_TOKEN"
```

##### Response (200)

```json
{
  "data": [
    {
      "id": "agent_011CZkYpogX7uDKUyvBTophP",
      "archived_at": null,
      "created_at": "2026-03-15T10:00:00Z",
      "model": {
        "id": "us.anthropic.claude-sonnet-5-5"
      },
      "name": "My First Agent",
      "resource_arn": null,
      "type": "agent",
      "updated_at": "2026-03-15T10:00:00Z",
      "version": 1
    }
  ],
  "next_page": "page_N"
}
```
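
To collect every version, a client can keep requesting pages until `next_page` is null or omitted. The sketch below reuses the URL, headers, and environment variables from the example request. The function names are hypothetical, and it assumes the `next_page` value is passed back unchanged as the `page` query parameter.

```bash
# Hypothetical helper: fetches one page. $1 is the cursor, empty for the first page.
fetch_versions_page() {
  url="https://bedrock.$AWS_REGION.amazonaws.com/anthropic/v1/agents/$AGENT_ID/versions?limit=100"
  if [ -n "$1" ]; then
    # The cursor pattern allows only URL-safe characters, so no encoding is needed.
    url="$url&page=$1"
  fi
  curl --fail --silent --show-error "$url" \
      -H 'anthropic-version: 2026-10-21' \
      -H 'anthropic-beta: managed-agents-2026-04-01' \
      --aws-sigv4 "aws:amz:$AWS_REGION:bedrock" \
      --user "$AWS_ACCESS_KEY_ID:$AWS_SECRET_ACCESS_KEY" \
      -H "x-amz-security-token: $AWS_SESSION_TOKEN"
}

# Hypothetical helper: prints each page's response body in order.
list_all_versions() {
  page=''
  while :; do
    body=$(fetch_versions_page "$page") || return 1
    printf '%s\n' "$body"
    # Extracts the cursor; the result is empty when next_page is null or omitted.
    page=$(printf '%s\n' "$body" |
      sed -n 's/.*"next_page" *: *"\(page_[A-Za-z0-9_-]*\)".*/\1/p')
    [ -n "$page" ] || break
  done
}
```

Running `list_all_versions > versions.txt` writes one JSON document per page. The `sed` expression avoids an extra dependency, but a JSON parser would be the sturdier choice in production code.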