---
title: Agents
url: https://platform.claude.com/docs/en/api/beta/agents
---

# Agents

See the [Amazon Bedrock version](/docs/en/api/http/beta/bedrock/agents.md) of this page.

## Create Agent

**POST** `/v1/agents`

Creates a new agent.
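
A minimal sketch of a create request that sends only the two required body fields, `name` and `model`, plus the required beta header. `build_create_agent_request` is a hypothetical helper.

```python
import json
import urllib.request

BASE_URL = "https://api.anthropic.com"


def build_create_agent_request(
    api_key: str, name: str, model: str
) -> urllib.request.Request:
    """Hypothetical helper: build (but do not send) a POST /v1/agents request."""
    body = json.dumps({"name": name, "model": model}).encode("utf-8")
    return urllib.request.Request(
        f"{BASE_URL}/v1/agents",
        data=body,
        method="POST",
        headers={
            "content-type": "application/json",
            "Authorization": f"Bearer {api_key}",
            "anthropic-version": "2026-10-21",
            "anthropic-beta": "managed-agents-2026-04-01",  # Required beta.
        },
    )


# Placeholder key and illustrative agent name.
request = build_create_agent_request(
    "YOUR_API_KEY", "Research assistant", "claude-opus-5-5"
)
```

Passing `request` to `urllib.request.urlopen` would send it; building it separately makes the payload easy to inspect first.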

### Headers

- `"anthropic-version": optional string`

  The version of the Claude API you want to use.

  Read more about versioning and our version history [here](https://platform.claude.com/docs/en/api/versioning?sdk=http).

- `"anthropic-beta": optional array of AnthropicBeta`

  This endpoint is in beta: requests must send `managed-agents-2026-04-01` in this header.

  - `string`

  - `"computer-use-2024-10-22"`

  - `"computer-use-2025-01-24"`

  - `"output-128k-2025-02-19"`

  - `"mcp-client-2025-04-04"`

  - `"mcp-client-2025-11-20"`

  - `"dev-full-thinking-2025-05-14"`

  - `"interleaved-thinking-2025-05-14"`

  - `"code-execution-2025-05-22"`

  - `"context-1m-2025-08-07"`

  - `"context-management-2025-06-27"`

  - `"model-context-window-exceeded-2025-08-26"`

  - `"fast-mode-2026-02-01"`

  - `"output-300k-2026-03-24"`

  - `"user-profiles-2026-03-24"`

  - `"user-profiles-2026-08-18"`

  - `"user-profiles-2026-09-04"`

  - `"advisor-tool-2026-03-01"`

  - `"managed-agents-2026-04-01"`

  - `"dreaming-2026-04-21"`

  - `"thinking-token-count-2026-05-13"`

  - `"server-side-fallback-2026-06-01"`

  - `"server-side-fallback-2026-07-01"`

  - `"fallback-credit-2026-06-01"`

  - `"fallback-credit-2026-07-01"`

  - `"agent-memory-2026-07-22"`

  - `"mid-conversation-tool-changes-2026-07-01"`

  - `"compact-2026-01-12"`

  - `"computer-use-2025-11-24"`

  - `"mcp-tunnels-2026-06-22"`

  - `"structured-outputs-2025-11-13"`

  - `"task-budgets-2026-03-13"`

  - `"thinking-display-updates-2026-08-18"`

  - `"mid-conversation-output-config-2026-07-01"`

  - `"thinking-binding-controls-2026-08-01"`

  - `"mid-conversation-system-clear-at-2026-08-21"`

  - `"compact-2026-09-04"`

  - `"inline-tools-2026-09-15"`

  - `"mcp-client-2026-09-15"`

  - `"ce-plugins-2026-09-01"`

  - `"spend-limit-reads-2026-09-26"`

  - `"telemetry-destinations-2026-08-11"`

  - `"webhooks-2026-10-07"`

  - `"admin-user-sign-out-2026-10-08"`

  - `"message-threads-2026-08-12"`

  - `"analytics-usage-cost-2026-08-24"`

  - `"experimental-claude-tag-2026-10-21"`

  - `"admin-ip-allowlist-2026-10-22"`

  - `"ce-claude-code-managed-settings-2026-10-06"`

  - `"ce-connectors-2026-09-16"`

  - `"ce-project-tags-2026-10-09"`

  - `"efs-2026-10-01"`

  - `"google-managed-data-controls-2026-09-01"`

  - `"mcp-client-2026-11-21"`

  - `"platform-efs-attestation-2026-11-05"`

  - `"resumption-2026-10-08"`

  - `"thinking-display-titles-2026-12-01"`

  - `"user-profiles-billing-2026-10-01"`

- `"anthropic-workspace-id": optional string`

  Optional header to select the Workspace for this request. The value is a Workspace ID (for example, `wrkspc_011CZkZaBF1tNoB5wlCeusgy`).

  Only needed for credentials that can act on more than one Workspace. A credential that belongs to a specific Workspace may omit it; if sent, it must match that Workspace.
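
The headers above can be assembled as in this sketch, which always includes the required beta and adds the optional headers only when they are supplied. Multiple beta names are sent as one comma-separated value, and authentication uses `Authorization: Bearer`; `build_headers` is a hypothetical helper.

```python
from typing import Iterable, Optional

REQUIRED_BETA = "managed-agents-2026-04-01"


def build_headers(
    api_key: str,
    extra_betas: Iterable[str] = (),
    version: Optional[str] = None,
    workspace_id: Optional[str] = None,
) -> dict:
    """Hypothetical helper: build request headers for the Agents endpoint."""
    # dict.fromkeys removes duplicates while keeping the required beta first.
    betas = list(dict.fromkeys([REQUIRED_BETA, *extra_betas]))
    headers = {
        "content-type": "application/json",
        "Authorization": f"Bearer {api_key}",
        "anthropic-beta": ",".join(betas),  # Comma-separated list.
    }
    if version is not None:
        headers["anthropic-version"] = version
    # Needed only when the credential can act on more than one Workspace.
    if workspace_id is not None:
        headers["anthropic-workspace-id"] = workspace_id
    return headers


headers = build_headers(
    "YOUR_API_KEY",
    version="2026-10-21",
    workspace_id="wrkspc_011CZkZaBF1tNoB5wlCeusgy",
)
```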

### Body parameters
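
As an orientation to the fields listed in this section, the sketch below shows a request body that uses the object form of `model`, along with a client-side check of several documented limits. `check_limits` is a hypothetical helper and the field values are illustrative; the server's validation remains authoritative.

```python
import re

# The role_arn pattern from this reference; fullmatch supplies the anchors.
ROLE_ARN = re.compile(r"arn:aws(-[a-z]+)*:iam::[0-9]{12}:role/[\w+=,.@/-]+")


def check_limits(body: dict) -> list:
    """Hypothetical helper: return the names of fields that break a limit."""
    errors = []
    if "model" not in body:
        errors.append("model")
    if not 1 <= len(body.get("name", "")) <= 256:
        errors.append("name")
    if len(body.get("description") or "") > 2048:
        errors.append("description")
    metadata = body.get("metadata") or {}
    if len(metadata) > 16 or any(
        len(key) > 64 or len(value) > 512 for key, value in metadata.items()
    ):
        errors.append("metadata")
    identity = body.get("execution_identity") or {}
    if identity.get("type") == "aws_role":
        arn = identity.get("role_arn", "")
        if len(arn) > 2048 or not ROLE_ARN.fullmatch(arn):
            errors.append("execution_identity")
    return errors


body = {
    "name": "Research assistant",
    "model": {"id": "claude-opus-5-5", "effort": "high", "speed": "standard"},
    "system": "Answer with cited sources.",
    "metadata": {"team": "docs"},
    "execution_identity": {
        "type": "aws_role",
        "role_arn": "arn:aws:iam::123456789012:role/my-agent-runner",
    },
}
```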

- `model: BetaManagedAgentsModel or BetaManagedAgentsModelConfigParams`

  Model identifier. Accepts the [model string](https://platform.claude.com/docs/en/about-claude/models/overview?sdk=http#latest-models-comparison), e.g. `claude-opus-5-5`, or a `model_config` object for additional configuration control.

  - `BetaManagedAgentsModel = "claude-opus-5-6" or "claude-sonnet-5-6" or "claude-fable-5-2" or 15 more or string`

    The model that will power your agent.

    See [models](https://docs.anthropic.com/en/docs/models-overview) for additional details and options.

    - `"claude-opus-5-6"`

      Powerful intelligence for coding, knowledge work, and long-running agents

    - `"claude-sonnet-5-6"`

      Efficient model for coding and agents

    - `"claude-fable-5-2"`

      Built for the most ambitious work in coding, enterprise workflows, and the sciences

    - `"claude-haiku-5-5"`

      Fastest model for high-volume, real-time tasks

    - `"claude-sonnet-5-5"`

      Efficient model for coding and agents

    - `"claude-opus-5-5"`

      Powerful intelligence for coding, knowledge work, and long-running agents

    - `"claude-fable-5-1"`

      Frontier intelligence for ambitious tasks across coding, scientific discovery, and enterprise workflows

    - `"claude-sonnet-5"`

      Efficient model for coding and agents

    - `"claude-fable-5"`

      Next generation of intelligence for the hardest knowledge work and coding problems

    - `"claude-opus-5"`

      Powerful intelligence for long-running agents and coding

    - `"claude-opus-4-8"`

      Powerful intelligence for long-running agents and coding

    - `"claude-opus-4-7"`

      Powerful intelligence for long-running agents and coding

    - `"claude-opus-4-6"`

      Powerful intelligence for long-running agents and coding

    - `"claude-sonnet-4-6"`

      Best combination of speed and intelligence

    - `"claude-haiku-4-5"`

    - `"claude-haiku-4-5-20251001"`

    - `"claude-opus-4-5"`

      **Deprecated**: Will reach end-of-life on January 22, 2027. Please migrate to `claude-opus-5-5`. Visit https://docs.anthropic.com/en/docs/resources/model-deprecations for more information.

      Powerful intelligence for long-running agents and coding

    - `"claude-opus-4-5-20251101"`

      **Deprecated**: Will reach end-of-life on January 22, 2027. Please migrate to `claude-opus-5-5`. Visit https://docs.anthropic.com/en/docs/resources/model-deprecations for more information.

      Powerful intelligence for long-running agents and coding

    - `string`

  - `BetaManagedAgentsModelConfigParams object`

    An object that selects the model and provides additional control over how it is used.

    - `id: BetaManagedAgentsModel`

      The model that will power your agent.

      See [models](https://docs.anthropic.com/en/docs/models-overview) for additional details and options.

    - `effort: optional "low" or "medium" or "high" or 2 more or BetaManagedAgentsEffortLow or BetaManagedAgentsEffortMedium or 3 more or null`

      How hard Claude works on each inference call. Accepts a bare level string (`"high"`) or `{"type": "high"}`. On create, omitting it resolves the per-model default; on update, omitting it leaves the stored value unchanged.

      - `"low"`

        Low effort. Favors latency over reasoning depth.

      - `"medium"`

        Medium effort. Balances latency and reasoning depth.

      - `"high"`

        High effort. Favors reasoning depth.

      - `"xhigh"`

        Extra-high effort. Not all models accept this level.

      - `"max"`

        Maximum effort. Favors reasoning depth over latency.

      - `BetaManagedAgentsEffortLow object`

        Low effort. Favors latency over reasoning depth.

        - `type: "low"`

      - `BetaManagedAgentsEffortMedium object`

        Medium effort. Balances latency and reasoning depth.

        - `type: "medium"`

      - `BetaManagedAgentsEffortHigh object`

        High effort. Favors reasoning depth.

        - `type: "high"`

      - `BetaManagedAgentsEffortXHigh object`

        Extra-high effort. Not all models accept this level.

        - `type: "xhigh"`

      - `BetaManagedAgentsEffortMax object`

        Maximum effort. Favors reasoning depth over latency.

        - `type: "max"`

    - `inference_geo: optional string or null`

      Geographic region for model inference. When unset, requests fall back to the workspace's `default_inference_geo`. On update, `model` is replaced as a whole object, so omitting `inference_geo` clears it.

    - `speed: optional "standard" or "fast" or null`

      Inference speed mode. `fast` provides significantly faster output token generation at premium pricing. Defaults to `standard`. Not all models support `fast`; invalid combinations are rejected at create time.

      - `"standard"`

      - `"fast"`

- `name: string`

  Human-readable name for the agent.

  minLength: 1, maxLength: 256

- `description: optional string or null`

  Description of what the agent does.

  maxLength: 2048

- `execution_identity: optional BetaManagedAgentsExecutionIdentityParams or null`

  Execution principal for runs of this agent. Omitting it, sending `null`, or sending `{"type": "service_account"}` stores the default, the Anthropic-managed service account.

  - `BetaManagedAgentsAWSRoleExecutionIdentityParams object`

    An AWS IAM role principal.

    - `type: "aws_role"`

    - `role_arn: string`

      The IAM role's ARN, e.g. `arn:aws:iam::123456789012:role/my-agent-runner`. Maximum 2048 characters.

      maxLength: 2048, pattern: `^arn:aws(-[a-z]+)*:iam::[0-9]{12}:role/[\w+=,.@/-]+$`

  - `BetaManagedAgentsServiceAccountExecutionIdentityParams object`

    The Anthropic-managed service account, which is the default execution principal. Carries no identifier.

    - `type: "service_account"`

- `mcp_servers: optional array of BetaManagedAgentsURLMCPServerParams`

  MCP servers this agent connects to. Maximum 20. Names must be unique within the array. Every server must be referenced by an `mcp_toolset` in `tools`; unreferenced servers are rejected. See the [MCP connector guide](https://platform.claude.com/docs/en/managed-agents/mcp-connector?sdk=http).

  - `type: "url"`

  - `name: string`

    Unique name for this server, referenced by `mcp_toolset` configurations. 1-255 characters.

    minLength: 1, maxLength: 255

  - `url: string`

    Endpoint URL for the MCP server.

    maxLength: 2048

- `metadata: optional map[string]`

  Arbitrary key-value metadata. Maximum 16 pairs, with keys up to 64 characters and values up to 512 characters.

- `multiagent: optional BetaManagedAgentsMultiagentParams or null`

  Multiagent orchestration configuration.

  - `BetaManagedAgentsMultiagentCoordinatorParams object`

    A coordinator topology: the session's primary thread orchestrates work by spawning session threads, each running an agent drawn from the `agents` roster. Recommendation: use `multiagent_20261001` instead of `coordinator`.

    - `type: "coordinator"`

    - `agents: array of BetaManagedAgentsMultiagentRosterEntryParams`

      Agents the coordinator may spawn as session threads. 1–20 entries. Each entry is an agent ID string, a `{"type":"agent"}` reference with an `id` and optional `version`, `{"type":"self"}` to allow recursive self-invocation, or a `{"type":"advisor"}` entry naming an advisor `model`. Entries must reference distinct agents (after resolving `self` and string forms); at most one `self` is allowed. Referenced agents must exist, must not be archived, and must not themselves have `multiagent` set (depth limit 1).

      - `string`

      - `BetaManagedAgentsAgentParams object`

        Specification for an Agent. Provide a specific `version`, or use the short form `agent="agent_id"` for the most recent version.

        - `type: "agent"`

        - `id: string`

          The `agent` ID.

          minLength: 1, maxLength: 128

        - `version: optional number`

          The specific `agent` version to use. Omit to use the latest version. Must be at least 1 if specified.

          format: int32

      - `BetaManagedAgentsMultiagentSelfParams object`

        Sentinel roster entry meaning "the agent that owns this configuration". Resolved server-side to a concrete agent reference.

        - `type: "self"`

      - `BetaManagedAgentsAdvisorParams object`

        Platform advisor roster entry: a model the session's primary thread may consult mid-turn. At most one per roster; the entry occupies the roster name `anthropic.advisor`.

        - `type: "advisor"`

        - `model: string`

          A Claude model ID. The model must be permitted as an advisor for this agent's model.

          minLength: 1, maxLength: 256

  - `BetaManagedAgentsMultiagent20261001Params object`

    Multiagent configuration with three members (`advisor`, `subagents`, and `workflows`), each enabled or disabled independently.

    On an update, if the agent's stored `multiagent` also has type `multiagent_20261001`, this configuration is merged into the stored one, level by level, instead of replacing it. A key that the update omits keeps its stored value. A key sent as `null` takes its default (on create as well), so `"workflows": null` enables workflows. An object sent with a `type` other than the stored one replaces the stored object, and the keys that it omits take their defaults. A `predefined_agents` list that is sent replaces the stored list.

    Every object that is sent needs its `type`, and an enabled `advisor` needs its `model`. All other validation applies to the merged result.

    - `type: "multiagent_20261001"`

    - `advisor: optional BetaManagedAgentsMultiagentAdvisorParams or null`

      Whether the session's primary thread can consult an advisor model. Defaults to disabled.

      - `BetaManagedAgentsMultiagentAdvisorEnabledParams object`

        The session's primary thread can consult `model` mid-turn.

        - `type: "enabled"`

        - `model: string`

          A Claude model ID. The model must be permitted as an advisor for this agent's model.

          minLength: 1, maxLength: 256

      - `BetaManagedAgentsMultiagentAdvisorDisabledParams object`

        The agent has no advisor.

        - `type: "disabled"`

    - `subagents: optional BetaManagedAgentsMultiagentSubagentsParams or null`

      Whether the agent can spawn session threads. Defaults to enabled.

      - `BetaManagedAgentsMultiagentSubagentsEnabledParams object`

        The agent can spawn session threads. Each thread runs a predefined agent, which is a saved agent in `predefined_agents`, or an inline agent, which the agent defines when it spawns the thread and which is not saved. If `inline_agents` is disabled, `predefined_agents` must name at least one agent.

        - `type: "enabled"`

        - `inline_agents: optional BetaManagedAgentsMultiagentInlineAgentsParams or null`

          Whether the agent can define inline agents when it spawns session threads. Defaults to enabled.

          - `BetaManagedAgentsMultiagentInlineAgentsEnabledParams object`

            The agent can define inline agents.

            - `type: "enabled"`

          - `BetaManagedAgentsMultiagentInlineAgentsDisabledParams object`

            The agent cannot define inline agents.

            - `type: "disabled"`

        - `predefined_agents: optional array of BetaManagedAgentsMultiagentPredefinedAgentParams or null`

          Predefined agents that this agent can spawn as session threads. At most 20. Defaults to `null`. Both `null` and an empty list mean no predefined agents. This list is separate from `workflows.predefined_agents`, and an agent in one list is not added to the other.

          - `string`

          - `BetaManagedAgentsAgentParams object`

            Specification for an Agent. Provide a specific `version`, or use the short form `agent="agent_id"` for the most recent version.

          - `BetaManagedAgentsMultiagentSelfParams object`

            Sentinel roster entry meaning "the agent that owns this configuration". Resolved server-side to a concrete agent reference.

      - `BetaManagedAgentsMultiagentSubagentsDisabledParams object`

        The agent cannot spawn session threads.

        - `type: "disabled"`

    - `workflows: optional BetaManagedAgentsMultiagentWorkflowsParams or null`

      Whether the agent can start workflow runs. Defaults to enabled.

      - `BetaManagedAgentsMultiagentWorkflowsEnabledParams object`

        The agent can start workflow runs. Each run follows a plan, a program that the agent writes. A plan can use predefined agents, which are the saved agents in `predefined_agents`, and inline agents, which it defines itself and which are not saved. If `inline_agents` is disabled, `predefined_agents` must name at least one agent.

        - `type: "enabled"`

        - `inline_agents: optional BetaManagedAgentsMultiagentInlineAgentsParams or null`

          Whether a run's plan can define inline agents. Defaults to enabled.

        - `predefined_agents: optional array of BetaManagedAgentsMultiagentPredefinedAgentParams or null`

          Predefined agents that a run's plan can use. At most 20. Defaults to `null`. Both `null` and an empty list mean no predefined agents. This list is separate from `subagents.predefined_agents`, and an agent in one list is not added to the other.

          - `string`

          - `BetaManagedAgentsAgentParams object`

            Specification for an Agent. Provide a specific `version`, or use the short form `agent="agent_id"` for the most recent version.

          - `BetaManagedAgentsMultiagentSelfParams object`

            Sentinel roster entry meaning "the agent that owns this configuration". Resolved server-side to a concrete agent reference.

      - `BetaManagedAgentsMultiagentWorkflowsDisabledParams object`

        The agent cannot start workflow runs.

        - `type: "disabled"`

- `skills: optional array of BetaManagedAgentsSkillParams`

  Skills available to the agent.

  - `BetaManagedAgentsAnthropicSkillParams object`

    An Anthropic-managed skill.

    - `type: "anthropic"`

    - `skill_id: string`

      Identifier of the Anthropic skill (e.g., "xlsx").

      minLength: 1, maxLength: 64

    - `version: optional string or null`

      Version to pin. Defaults to latest if omitted.

      minLength: 1, maxLength: 64

  - `BetaManagedAgentsCustomSkillParams object`

    A user-created custom skill.

    - `type: "custom"`

    - `skill_id: string`

      Tagged ID of the custom skill (e.g., "skill_01XJ5...").

      minLength: 1, maxLength: 64

    - `version: optional string or null`

      Version to pin. Defaults to latest if omitted.

      minLength: 1, maxLength: 64

- `system: optional string or null`

  System prompt for the agent. Up to 400,000 bytes of UTF-8 text.

- `tools: optional array of BetaManagedAgentsAgentToolset20260401Params or BetaManagedAgentsMCPToolsetParams or BetaManagedAgentsCustomToolParams`

  Tool configurations available to the agent. Maximum 256 tools across all toolsets.

  - `BetaManagedAgentsAgentToolset20260401Params object`

    Configuration for built-in agent tools. Use this to enable or disable groups of tools available to the agent.

    - `type: "agent_toolset_20260401"`

    - `configs: optional array of BetaManagedAgentsAgentToolConfigParams`

      Per-tool configuration overrides.

      - `BetaManagedAgentsBashToolConfigParams object`

        Configuration override for the bash tool.

        - `type: optional "bash"`

        - `name: "bash"`

          Must be "bash".

        - `enabled: optional boolean or null`

          Whether this tool is enabled and available to Claude. Overrides the `default_config` setting.

        - `permission_policy: optional BetaManagedAgentsAlwaysAllowPolicy or BetaManagedAgentsAlwaysAskPolicy or BetaManagedAgentsAutoPolicy or null`

          Permission policy for this tool. Controls whether tool calls are auto-approved or require confirmation.

          - `BetaManagedAgentsAlwaysAllowPolicy object`

            Tool calls are automatically approved without user confirmation.

            - `type: "always_allow"`

          - `BetaManagedAgentsAlwaysAskPolicy object`

            Tool calls require user confirmation before execution.

            - `type: "always_ask"`

          - `BetaManagedAgentsAutoPolicy object`

            The server decides each tool call individually. Using the tool, its input, and the session content so far, it judges whether the call is safe to execute or high-risk: a call judged safe evaluates to allow, and a call judged high-risk evaluates to deny. A call the server cannot judge evaluates to ask or, for some causes, to deny (for example, when the organization is out of credits or has reached a spend limit).

            - `type: "auto"`

      - `BetaManagedAgentsEditToolConfigParams object`

        Configuration override for the edit tool.

        - `type: optional "edit"`

        - `name: "edit"`

          Must be "edit".

        - `enabled: optional boolean or null`

          Whether this tool is enabled and available to Claude. Overrides the `default_config` setting.

        - `permission_policy: optional BetaManagedAgentsAlwaysAllowPolicy or BetaManagedAgentsAlwaysAskPolicy or BetaManagedAgentsAutoPolicy or null`

          Permission policy for this tool. Controls whether tool calls are auto-approved or require confirmation.

          - `BetaManagedAgentsAlwaysAllowPolicy object`

            Tool calls are automatically approved without user confirmation.

          - `BetaManagedAgentsAlwaysAskPolicy object`

            Tool calls require user confirmation before execution.

          - `BetaManagedAgentsAutoPolicy object`

            The server decides each tool call individually. Using the tool, its input, and the session content so far, it judges whether the call is safe to execute or high-risk: a call judged safe evaluates to allow, and a call judged high-risk evaluates to deny. A call the server cannot judge evaluates to ask or, for some causes, to deny (for example, when the organization is out of credits or has reached a spend limit).

      - `BetaManagedAgentsReadToolConfigParams object`

        Configuration override for the read tool.

        - `type: optional "read"`

        - `name: "read"`

          Must be "read".

        - `enabled: optional boolean or null`

          Whether this tool is enabled and available to Claude. Overrides the `default_config` setting.

        - `permission_policy: optional BetaManagedAgentsAlwaysAllowPolicy or BetaManagedAgentsAlwaysAskPolicy or BetaManagedAgentsAutoPolicy or null`

          Permission policy for this tool. Controls whether tool calls are auto-approved or require confirmation.

          - `BetaManagedAgentsAlwaysAllowPolicy object`

            Tool calls are automatically approved without user confirmation.

          - `BetaManagedAgentsAlwaysAskPolicy object`

            Tool calls require user confirmation before execution.

          - `BetaManagedAgentsAutoPolicy object`

            The server decides each tool call individually. Using the tool, its input, and the session content so far, it judges whether the call is safe to execute or high-risk: a call judged safe evaluates to allow, and a call judged high-risk evaluates to deny. A call the server cannot judge evaluates to ask or, for some causes, to deny (for example, when the organization is out of credits or has reached a spend limit).

      - `BetaManagedAgentsWriteToolConfigParams object`

        Configuration override for the write tool.

        - `type: optional "write"`

        - `name: "write"`

          Must be "write".

        - `enabled: optional boolean or null`

          Whether this tool is enabled and available to Claude. Overrides the `default_config` setting.

        - `permission_policy: optional BetaManagedAgentsAlwaysAllowPolicy or BetaManagedAgentsAlwaysAskPolicy or BetaManagedAgentsAutoPolicy or null`

          Permission policy for this tool. Controls whether tool calls are auto-approved or require confirmation.

          - `BetaManagedAgentsAlwaysAllowPolicy object`

            Tool calls are automatically approved without user confirmation.

          - `BetaManagedAgentsAlwaysAskPolicy object`

            Tool calls require user confirmation before execution.

          - `BetaManagedAgentsAutoPolicy object`

            The server decides each tool call individually. Using the tool, its input, and the session content so far, it judges whether the call is safe to execute or high-risk: a call judged safe evaluates to allow, and a call judged high-risk evaluates to deny. A call the server cannot judge evaluates to ask or, for some causes, to deny (for example, when the organization is out of credits or has reached a spend limit).

      - `BetaManagedAgentsGlobToolConfigParams object`

        Configuration override for the glob tool.

        - `type: optional "glob"`

        - `name: "glob"`

          Must be "glob".

        - `enabled: optional boolean or null`

          Whether this tool is enabled and available to Claude. Overrides the `default_config` setting.

        - `permission_policy: optional BetaManagedAgentsAlwaysAllowPolicy or BetaManagedAgentsAlwaysAskPolicy or BetaManagedAgentsAutoPolicy or null`

          Permission policy for this tool. Controls whether tool calls are auto-approved or require confirmation.

          - `BetaManagedAgentsAlwaysAllowPolicy object`

            Tool calls are automatically approved without user confirmation.

          - `BetaManagedAgentsAlwaysAskPolicy object`

            Tool calls require user confirmation before execution.

          - `BetaManagedAgentsAutoPolicy object`

            The server decides each tool call individually. Using the tool, its input, and the session content so far, it judges whether the call is safe to execute or high-risk: a call judged safe evaluates to allow, and a call judged high-risk evaluates to deny. A call the server cannot judge evaluates to ask or, for some causes, to deny (for example, when the organization is out of credits or has reached a spend limit).

      - `BetaManagedAgentsGrepToolConfigParams object`

        Configuration override for the grep tool.

        - `type: optional "grep"`

        - `name: "grep"`

          Must be "grep".

        - `enabled: optional boolean or null`

          Whether this tool is enabled and available to Claude. Overrides the `default_config` setting.

        - `permission_policy: optional BetaManagedAgentsAlwaysAllowPolicy or BetaManagedAgentsAlwaysAskPolicy or BetaManagedAgentsAutoPolicy or null`

          Permission policy for this tool. Controls whether tool calls are auto-approved or require confirmation.

          - `BetaManagedAgentsAlwaysAllowPolicy object`

            Tool calls are automatically approved without user confirmation.

          - `BetaManagedAgentsAlwaysAskPolicy object`

            Tool calls require user confirmation before execution.

          - `BetaManagedAgentsAutoPolicy object`

            The server decides each tool call individually. Using the tool, its input, and the session content so far, it judges whether the call is safe to execute or high-risk: a call judged safe evaluates to allow, and a call judged high-risk evaluates to deny. A call the server cannot judge evaluates to ask or, for some causes, to deny (for example, when the organization is out of credits or has reached a spend limit).

      - `BetaManagedAgentsWebFetchToolConfigParams object`

        Configuration override for the web_fetch tool.

        - `type: optional "web_fetch"`

        - `name: "web_fetch"`

          Must be "web_fetch".

        - `allowed_domains: optional array of string`

          Only fetch URLs whose host is one of these domains or a subdomain of one. Each entry is a plain hostname like "docs.example.com" (no scheme, port, or path). At most 64 entries; an empty list is rejected (omit the field instead). Cannot be combined with `blocked_domains`.

        - `blocked_domains: optional array of string`

          Never fetch URLs whose host is one of these domains or a subdomain of one. Each entry is a plain hostname like "ads.example.com" (no scheme, port, or path). At most 64 entries; an empty list is rejected (omit the field instead). Cannot be combined with `allowed_domains`.

        - `enabled: optional boolean or null`

          Whether this tool is enabled and available to Claude. Overrides the `default_config` setting.

        - `max_content_tokens: optional number or null`

          Maximum number of tokens of fetched text content to include in context per call. Does not apply to binary content such as PDFs.

          format: int32

        - `permission_policy: optional BetaManagedAgentsAlwaysAllowPolicy or BetaManagedAgentsAlwaysAskPolicy or BetaManagedAgentsAutoPolicy or null`

          Permission policy for this tool. Controls whether tool calls are auto-approved or require confirmation.

          - `BetaManagedAgentsAlwaysAllowPolicy object`

            Tool calls are automatically approved without user confirmation.

          - `BetaManagedAgentsAlwaysAskPolicy object`

            Tool calls require user confirmation before execution.

          - `BetaManagedAgentsAutoPolicy object`

            The server decides each tool call individually. Using the tool, its input, and the session content so far, it judges whether the call is safe to execute or high-risk: a call judged safe evaluates to allow, and a call judged high-risk evaluates to deny. A call the server cannot judge evaluates to ask or, for some causes, to deny (for example, when the organization is out of credits or has reached a spend limit).

        - `url_sources: optional BetaManagedAgentsWebFetchURLSourcesParams or null`

          Which sources contribute URLs the tool may fetch. Omit to allow every source.

          - `client_tool_results: optional BetaManagedAgentsWebFetchURLSourceToolFilterParams or null`

            Which custom tools' results contribute URLs that may be fetched: `"all"` (the default), `"none"`, or an `only` or `except` list. Each name in a list must be a custom tool in the same `tools` array.

            - `BetaManagedAgentsWebFetchURLSourceShorthand = "all" or "none"`

              String form of a `url_sources` value that has no field other than its type: `"all"` means `{"type": "all"}` and `"none"` means `{"type": "none"}`.

              - `"all"`

              - `"none"`

            - `BetaManagedAgentsWebFetchURLSourceToolFilter = BetaManagedAgentsWebFetchURLSourceAll or BetaManagedAgentsWebFetchURLSourceNone or BetaManagedAgentsWebFetchURLSourceOnly or BetaManagedAgentsWebFetchURLSourceExcept`

              Which tools' results contribute URLs that may be fetched.

              - `BetaManagedAgentsWebFetchURLSourceAll object`

                Every URL from this source may be fetched. This is the default.

                - `type: "all"`

              - `BetaManagedAgentsWebFetchURLSourceNone object`

                This source contributes no URLs that may be fetched.

                - `type: "none"`

              - `BetaManagedAgentsWebFetchURLSourceOnly object`

                Only the named tools' results contribute URLs that may be fetched.

                - `type: "only"`

                - `tools: array of BetaManagedAgentsWebFetchURLSourceToolReference`

                  The tools whose results contribute. Between 1 and 128 entries, each with a different name. An empty list is rejected; use "none" to allow no tool's results.

                  - `type: "tool_reference"`

                    Must be "tool_reference".

                  - `name: string`

                    Name of the tool. Matching is exact and case-sensitive.

                    minLength: 1, maxLength: 128

              - `BetaManagedAgentsWebFetchURLSourceExcept object`

                Every tool's results contribute URLs that may be fetched, except the named tools' results.

                - `type: "except"`

                - `tools: array of BetaManagedAgentsWebFetchURLSourceToolReference`

                  The tools whose results do not contribute. Between 1 and 128 entries, each with a different name. An empty list is rejected; use "all" to allow every tool's results.

                  - `type: "tool_reference"`

                    Must be "tool_reference".

                  - `name: string`

                    Name of the tool. Matching is exact and case-sensitive.

                    minLength: 1, maxLength: 128

          - `server_tool_results: optional BetaManagedAgentsWebFetchURLSourceToolFilterParams or null`

            Which of the `web_search` and `web_fetch` tools' results contribute URLs that may be fetched: `"all"` (the default), `"none"`, or an `only` or `except` list. Each name in a list must be `"web_search"` or `"web_fetch"`.

          - `user_input: optional BetaManagedAgentsWebFetchURLSourceUserInputParams or null`

            Whether URLs in the text of user messages may be fetched: "all" (the default) or "none".

            - `BetaManagedAgentsWebFetchURLSourceShorthand = "all" or "none"`

              String form of a `url_sources` value that has no field other than its type: "all" means `{"type": "all"}` and "none" means `{"type": "none"}`.

            - `BetaManagedAgentsWebFetchURLSourceUserInput = BetaManagedAgentsWebFetchURLSourceAll or BetaManagedAgentsWebFetchURLSourceNone`

              Whether URLs in the text of user messages may be fetched.

              - `BetaManagedAgentsWebFetchURLSourceAll object`

                Every URL from this source may be fetched. This is the default.

              - `BetaManagedAgentsWebFetchURLSourceNone object`

                This source contributes no URLs that may be fetched.

      - `BetaManagedAgentsWebSearchToolConfigParams object`

        Configuration override for the web_search tool.

        - `type: optional "web_search"`

        - `name: "web_search"`

          Must be "web_search".

        - `allowed_domains: optional array of string`

          Only return search results whose host is one of these domains or a subdomain of one. Each entry is a plain hostname like "docs.example.com" (no scheme or port; an optional path suffix is accepted). At most 64 entries; an empty list is rejected (omit the field instead). Cannot be combined with blocked_domains.

        - `blocked_domains: optional array of string`

          Never return search results whose host is one of these domains or a subdomain of one. Each entry is a plain hostname like "ads.example.com" (no scheme or port; an optional path suffix is accepted). At most 64 entries; an empty list is rejected (omit the field instead). Cannot be combined with allowed_domains.

        - `enabled: optional boolean or null`

          Whether this tool is enabled and available to Claude. Overrides the `default_config` setting.

        - `permission_policy: optional BetaManagedAgentsAlwaysAllowPolicy or BetaManagedAgentsAlwaysAskPolicy or BetaManagedAgentsAutoPolicy or null`

          Permission policy for this tool. Controls whether tool calls are auto-approved or require confirmation.

          - `BetaManagedAgentsAlwaysAllowPolicy object`

            Tool calls are automatically approved without user confirmation.

          - `BetaManagedAgentsAlwaysAskPolicy object`

            Tool calls require user confirmation before execution.

          - `BetaManagedAgentsAutoPolicy object`

            The server evaluates each tool call individually. Based on the tool, its input, and the session content so far, it allows calls it judges safe and denies calls it judges high-risk. If the server cannot reach a judgment, the call evaluates to `ask`, or to `deny` for some causes, such as when the organization is out of credits or has reached a spend limit.

        - `user_location: optional BetaManagedAgentsUserLocation or null`

          Approximate user location for search result localization.

          - `type: "approximate"`

            Location precision. Only "approximate" is supported.

          - `city: optional string or null`

            City name.

            minLength: 1, maxLength: 255

          - `country: optional string or null`

            Two-letter ISO 3166-1 country code, uppercase.

            pattern: ^[A-Z]{2}$

          - `region: optional string or null`

            Region or state name.

            minLength: 1, maxLength: 255

          - `timezone: optional string or null`

            IANA timezone identifier, e.g. "America/Los_Angeles".

            minLength: 1, maxLength: 255

    - `default_config: optional BetaManagedAgentsAgentToolsetDefaultConfigParams or null`

      Default configuration applied to all tools in this set.

      - `enabled: optional boolean or null`

        Whether tools are enabled and available to Claude by default. Defaults to true if not specified.

      - `permission_policy: optional BetaManagedAgentsAlwaysAllowPolicy or BetaManagedAgentsAlwaysAskPolicy or BetaManagedAgentsAutoPolicy or null`

        Default permission policy for tools. Controls whether tool calls are auto-approved or require confirmation.

        - `BetaManagedAgentsAlwaysAllowPolicy object`

          Tool calls are automatically approved without user confirmation.

        - `BetaManagedAgentsAlwaysAskPolicy object`

          Tool calls require user confirmation before execution.

        - `BetaManagedAgentsAutoPolicy object`

          The server evaluates each tool call individually. Based on the tool, its input, and the session content so far, it allows calls it judges safe and denies calls it judges high-risk. If the server cannot reach a judgment, the call evaluates to `ask`, or to `deny` for some causes, such as when the organization is out of credits or has reached a spend limit.

  - `BetaManagedAgentsMCPToolsetParams object`

    Configuration for tools from an MCP server defined in `mcp_servers`.

    - `type: "mcp_toolset"`

    - `mcp_server_name: string`

      Name of the MCP server. Must match a server name from the `mcp_servers` array. 1-255 characters.

      minLength: 1, maxLength: 255

    - `configs: optional array of BetaManagedAgentsMCPToolConfigParams`

      Per-tool configuration overrides.

      - `name: string`

        Name of the MCP tool to configure. 1-128 characters.

        minLength: 1, maxLength: 128

      - `enabled: optional boolean or null`

        Whether this tool is enabled. Overrides the `default_config` setting.

      - `permission_policy: optional BetaManagedAgentsAlwaysAllowPolicy or BetaManagedAgentsAlwaysAskPolicy or BetaManagedAgentsAutoPolicy or null`

        Permission policy for this tool. Overrides the `default_config` setting.

        - `BetaManagedAgentsAlwaysAllowPolicy object`

          Tool calls are automatically approved without user confirmation.

        - `BetaManagedAgentsAlwaysAskPolicy object`

          Tool calls require user confirmation before execution.

        - `BetaManagedAgentsAutoPolicy object`

          The server evaluates each tool call individually. Based on the tool, its input, and the session content so far, it allows calls it judges safe and denies calls it judges high-risk. If the server cannot reach a judgment, the call evaluates to `ask`, or to `deny` for some causes, such as when the organization is out of credits or has reached a spend limit.

    - `default_config: optional BetaManagedAgentsMCPToolsetDefaultConfigParams or null`

      Default configuration for all tools from this server.

      - `enabled: optional boolean or null`

        Whether tools are enabled by default. Defaults to true if not specified.

      - `permission_policy: optional BetaManagedAgentsAlwaysAllowPolicy or BetaManagedAgentsAlwaysAskPolicy or BetaManagedAgentsAutoPolicy or null`

        Default permission policy for tools from this server.

        - `BetaManagedAgentsAlwaysAllowPolicy object`

          Tool calls are automatically approved without user confirmation.

        - `BetaManagedAgentsAlwaysAskPolicy object`

          Tool calls require user confirmation before execution.

        - `BetaManagedAgentsAutoPolicy object`

          The server evaluates each tool call individually. Based on the tool, its input, and the session content so far, it allows calls it judges safe and denies calls it judges high-risk. If the server cannot reach a judgment, the call evaluates to `ask`, or to `deny` for some causes, such as when the organization is out of credits or has reached a spend limit.

  - `BetaManagedAgentsCustomToolParams object`

    A custom tool that is run by the API client, not by the agent. Calls reach the client as `agent.custom_tool_use` events, and each event says what the client does next. The tool's `permission_policy` sets how the server decides each call: it allows the call (`always_allow`), asks for a `user.tool_confirmation` first (`always_ask`), or judges each call individually and allows it, asks for confirmation, or denies it (`auto`).

    - `type: "custom"`

    - `description: string`

      Description of what the tool does, shown to the agent to help it decide when to use the tool.

      minLength: 1

    - `input_schema: BetaManagedAgentsCustomToolInputSchema`

      JSON Schema defining the expected input parameters for the tool.

      - `type: "object"`

      - `properties: optional map[unknown] or null`

      - `required: optional array of string or null`

    - `name: string`

      Unique name for the tool. 1-128 characters; letters, digits, underscores, and hyphens.

      minLength: 1, maxLength: 128, pattern: ^[a-zA-Z0-9_-]{1,128}$

    - `permission_policy: optional BetaManagedAgentsAlwaysAllowPolicy or BetaManagedAgentsAlwaysAskPolicy or BetaManagedAgentsAutoPolicy or null`

      Permission policy for this tool, evaluated by the server for each call. The decision is in `evaluated_permission` on the call's `agent.custom_tool_use` event. On allow, the client runs the tool and sends `user.custom_tool_result`. On ask, the client first answers with a `user.tool_confirmation` naming the event ID; if it allowed the call, it then runs the tool and sends `user.custom_tool_result` for the same ID. On deny, the client does not run the tool: the server closes the call with an error result, any result the client sends for that ID has no effect, and the agent continues. Defaults to `always_allow`.

      - `BetaManagedAgentsAlwaysAllowPolicy object`

        Tool calls are automatically approved without user confirmation.

      - `BetaManagedAgentsAlwaysAskPolicy object`

        Tool calls require user confirmation before execution.

      - `BetaManagedAgentsAutoPolicy object`

        The server evaluates each tool call individually. Based on the tool, its input, and the session content so far, it allows calls it judges safe and denies calls it judges high-risk. If the server cannot reach a judgment, the call evaluates to `ask`, or to `deny` for some causes, such as when the organization is out of credits or has reached a spend limit.
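
The tool parameters above can be assembled as in this minimal sketch, which checks a few of the documented limits locally before a request is sent. The helper functions, the `docs` server, and the `lookup_order` and `delete_page` tool names are hypothetical. The sketch also assumes that the request uses the same `agent_toolset_20260401` type, `configs` array, and `{"type": ...}` policy objects that appear in the response schema.

```python
import json
import re

CUSTOM_TOOL_NAME = re.compile(r"[a-zA-Z0-9_-]{1,128}")


def tool_filter(kind: str, names: list[str]) -> dict:
    """Hypothetical helper: build an "only" or "except" URL source filter."""
    if kind not in ("only", "except"):
        raise ValueError('kind must be "only" or "except"')
    if not 1 <= len(names) <= 128 or len(set(names)) != len(names):
        raise ValueError("expected 1 to 128 unique tool names")
    refs = [{"type": "tool_reference", "name": name} for name in names]
    return {"type": kind, "tools": refs}


def web_search_config(allowed=None, blocked=None) -> dict:
    """Hypothetical helper: build a web_search override with one domain list."""
    if allowed is not None and blocked is not None:
        raise ValueError("allowed_domains and blocked_domains cannot be combined")
    config = {"name": "web_search"}
    for key, domains in (("allowed_domains", allowed), ("blocked_domains", blocked)):
        if domains is None:
            continue  # Omit the field instead of sending an empty list.
        if not 1 <= len(domains) <= 64:
            raise ValueError(f"{key} must have 1 to 64 entries")
        config[key] = list(domains)
    return config


def custom_tool(name: str, description: str, properties: dict) -> dict:
    """Hypothetical helper: build a custom tool whose inputs are all required."""
    if not CUSTOM_TOOL_NAME.fullmatch(name):
        raise ValueError("invalid custom tool name")
    schema = {"type": "object", "properties": properties, "required": list(properties)}
    return {
        "type": "custom",
        "name": name,
        "description": description,
        "input_schema": schema,
        "permission_policy": {"type": "always_ask"},
    }


tools = [
    {
        "type": "agent_toolset_20260401",  # Assumed to match the response type.
        "configs": [
            web_search_config(allowed=["docs.example.com"]),
            {
                "name": "web_fetch",
                "url_sources": {
                    "user_input": "none",  # Shorthand for {"type": "none"}.
                    "server_tool_results": tool_filter("only", ["web_search"]),
                },
            },
        ],
    },
    {
        "type": "mcp_toolset",
        "mcp_server_name": "docs",  # Hypothetical; must appear in mcp_servers.
        "configs": [{"name": "delete_page", "enabled": False}],  # Hypothetical tool.
    },
    custom_tool(
        "lookup_order",  # Hypothetical tool name.
        "Look up an order by its ID.",
        {"order_id": {"type": "string"}},
    ),
]

print(json.dumps(tools, indent=2))
```

The local checks only mirror the limits listed on this page; the server's validation remains authoritative.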

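The client-side flow for a custom tool's `permission_policy` might look like this sketch. It assumes that `evaluated_permission` holds the string `allow`, `ask`, or `deny` and that the event ID is in an `id` field. The `run_tool`, `confirm`, and `send` callbacks are hypothetical stand-ins, and `send` does not reflect the real payload shape of the `user.*` events.

```python
from typing import Any, Callable


def handle_custom_tool_use(
    event: dict,
    run_tool: Callable[[dict], Any],        # Hypothetical: executes the tool.
    confirm: Callable[[dict], bool],        # Hypothetical: asks a person.
    send: Callable[[str, str, Any], None],  # Hypothetical: (type, ID, value).
) -> None:
    """React to one agent.custom_tool_use event."""
    decision = event["evaluated_permission"]  # Assumed: "allow", "ask", or "deny".
    event_id = event["id"]                    # Assumed field name.

    if decision == "deny":
        return  # The server closes the call itself, so nothing is sent.
    if decision == "ask":
        approved = confirm(event)
        # The confirmation goes out before the tool runs.
        send("user.tool_confirmation", event_id, approved)
        if not approved:
            return
    elif decision != "allow":
        raise ValueError(f"unexpected decision: {decision!r}")

    send("user.custom_tool_result", event_id, run_tool(event))


sent = []
handle_custom_tool_use(
    {"id": "example-event", "evaluated_permission": "ask"},  # Made-up event.
    run_tool=lambda event: "done",
    confirm=lambda event: True,
    send=lambda kind, event_id, value: sent.append((kind, event_id, value)),
)
print(sent)
```

Raising on an unrecognized decision keeps the client from running a tool that the server has not clearly allowed.
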
### Returns
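
As a rough guide to reading the returned object, this sketch lists the enabled built-in tools and interprets a `url_sources` filter, where null allows every source. The helper names are hypothetical, and the sample agent is a made-up, partial response that contains only the fields the helpers read.

```python
from typing import Optional


def enabled_tools(agent: dict) -> list[str]:
    """Hypothetical helper: names of enabled configs in the agent toolset."""
    return [
        config["name"]
        for toolset in agent["tools"]
        if toolset["type"] == "agent_toolset_20260401"
        for config in toolset["configs"]
        if config["enabled"]
    ]


def contributes_urls(tool_filter: Optional[dict], tool_name: str) -> bool:
    """Hypothetical helper: whether a tool's results supply fetchable URLs."""
    if tool_filter is None:
        return True  # Not set, which allows every tool's results.
    kind = tool_filter["type"]
    if kind in ("all", "none"):
        return kind == "all"
    # Names are compared exactly, so the lookup is case-sensitive.
    names = {ref["name"] for ref in tool_filter["tools"]}
    return tool_name in names if kind == "only" else tool_name not in names


# Made-up, partial response used only for illustration.
agent = {
    "tools": [
        {
            "type": "agent_toolset_20260401",
            "configs": [
                {"type": "bash", "name": "bash", "enabled": False},
                {"type": "web_fetch", "name": "web_fetch", "enabled": True},
            ],
        }
    ]
}
only_search = {
    "type": "only",
    "tools": [{"type": "tool_reference", "name": "web_search"}],
}

print(enabled_tools(agent))                        # ['web_fetch']
print(contributes_urls(only_search, "web_fetch"))  # False
```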

- `BetaManagedAgentsAgent object`

  A Managed Agents `agent`.

  - `type: "agent"`

  - `id: string`

  - `archived_at: string or null`

    When the agent was archived. Null if not archived.

    format: date-time

  - `created_at: string`

    A timestamp in RFC 3339 format.

    format: date-time

  - `description: string or null`

  - `execution_identity: BetaManagedAgentsExecutionIdentity`

    Execution principal for runs of this agent. Always present; `{"type": "service_account"}` when runs carry no customer-named principal.

    - `BetaManagedAgentsAWSRoleExecutionIdentity object`

      An AWS IAM role principal as returned in API responses.

      - `type: "aws_role"`

      - `role_arn: string`

        The IAM role's ARN.

    - `BetaManagedAgentsServiceAccountExecutionIdentity object`

      The Anthropic-managed service account as returned in API responses.

      - `type: "service_account"`

  - `mcp_servers: array of BetaManagedAgentsMCPServerURLDefinition`

    - `type: "url"`

    - `name: string`

    - `url: string`

  - `metadata: map[string]`

  - `model: BetaManagedAgentsModelConfig`

    Model identifier and configuration.

    - `id: BetaManagedAgentsModel`

      The model that will power your agent.

      See [models](https://docs.anthropic.com/en/docs/models-overview) for additional details and options.

      - `"claude-opus-5-6"`

        Powerful intelligence for coding, knowledge work, and long-running agents

      - `"claude-sonnet-5-6"`

        Efficient model for coding and agents

      - `"claude-fable-5-2"`

        Built for the most ambitious work in coding, enterprise workflows, and the sciences

      - `"claude-haiku-5-5"`

        Fastest model for high-volume, real-time tasks

      - `"claude-sonnet-5-5"`

        Efficient model for coding and agents

      - `"claude-opus-5-5"`

        Powerful intelligence for coding, knowledge work, and long-running agents

      - `"claude-fable-5-1"`

        Frontier intelligence for ambitious tasks across coding, scientific discovery, and enterprise workflows

      - `"claude-sonnet-5"`

        Efficient model for coding and agents

      - `"claude-fable-5"`

        Next generation of intelligence for the hardest knowledge work and coding problems

      - `"claude-opus-5"`

        Powerful intelligence for long-running agents and coding

      - `"claude-opus-4-8"`

        Powerful intelligence for long-running agents and coding

      - `"claude-opus-4-7"`

        Powerful intelligence for long-running agents and coding

      - `"claude-opus-4-6"`

        Powerful intelligence for long-running agents and coding

      - `"claude-sonnet-4-6"`

        Best combination of speed and intelligence

      - `"claude-haiku-4-5"`

      - `"claude-haiku-4-5-20251001"`

      - `"claude-opus-4-5"`

        **Deprecated**: Will reach end-of-life on January 22, 2027. Please migrate to claude-opus-5-5. Visit https://docs.anthropic.com/en/docs/resources/model-deprecations for more information.

        Powerful intelligence for long-running agents and coding

      - `"claude-opus-4-5-20251101"`

        **Deprecated**: Will reach end-of-life on January 22, 2027. Please migrate to claude-opus-5-5. Visit https://docs.anthropic.com/en/docs/resources/model-deprecations for more information.

        Powerful intelligence for long-running agents and coding

      - `string`

    - `effort: optional BetaManagedAgentsEffortLow or BetaManagedAgentsEffortMedium or BetaManagedAgentsEffortHigh or 2 more`

      How hard Claude works on each inference call. One of `low`, `medium`, `high`, `xhigh`, `max`. Always present; resolved to the per-model default at save time when not supplied.

      - `BetaManagedAgentsEffortLow object`

        Low effort. Favors latency over reasoning depth.

        - `type: "low"`

      - `BetaManagedAgentsEffortMedium object`

        Medium effort. Balances latency and reasoning depth.

        - `type: "medium"`

      - `BetaManagedAgentsEffortHigh object`

        High effort. Favors reasoning depth.

        - `type: "high"`

      - `BetaManagedAgentsEffortXHigh object`

        Extra-high effort. Not all models accept this level.

        - `type: "xhigh"`

      - `BetaManagedAgentsEffortMax object`

        Maximum effort. Favors reasoning depth over latency.

        - `type: "max"`

    - `inference_geo: optional string`

      Geographic region for model inference. When unset, requests fall back to the workspace's `default_inference_geo`.

    - `speed: optional "standard" or "fast"`

      Inference speed mode. `fast` provides significantly faster output token generation at premium pricing. Defaults to `standard`. Not all models support `fast`; invalid combinations are rejected at create time.

      - `"standard"`

      - `"fast"`

  - `multiagent: BetaManagedAgentsMultiagent or null`

    Multiagent orchestration configuration. Null when the agent is single-threaded.

    - `BetaManagedAgentsMultiagentCoordinator object`

      Resolved coordinator topology with a concrete agent roster.

      - `type: "coordinator"`

      - `agents: array of BetaManagedAgentsAgentReference or BetaManagedAgentsAdvisor`

        Agents the coordinator may spawn as session threads, each resolved to a specific version.

        - `BetaManagedAgentsAgentReference object`

          A resolved agent reference with a concrete version.

          - `type: "agent"`

          - `id: string`

          - `version: number`

            format: int32

        - `BetaManagedAgentsAdvisor object`

          Platform advisor roster entry: a model the session's primary thread may consult mid-turn.

          - `type: "advisor"`

          - `model: string`

            The advisor model ID.

    - `BetaManagedAgentsMultiagent20261001 object`

      Resolved multiagent configuration with three members, each enabled or disabled on its own.

      - `type: "multiagent_20261001"`

      - `advisor: BetaManagedAgentsMultiagentAdvisor`

        Whether the session's primary thread can consult an advisor model.

        - `BetaManagedAgentsMultiagentAdvisorEnabled object`

          The session's primary thread can consult `model` mid-turn.

          - `type: "enabled"`

          - `model: string`

            The advisor model ID.

        - `BetaManagedAgentsMultiagentAdvisorDisabled object`

          The agent has no advisor.

          - `type: "disabled"`

      - `subagents: BetaManagedAgentsMultiagentSubagents`

        Whether the agent can spawn session threads.

        - `BetaManagedAgentsMultiagentSubagentsEnabled object`

          The agent can spawn session threads.

          - `type: "enabled"`

          - `inline_agents: BetaManagedAgentsMultiagentInlineAgents`

            Whether the agent can define inline agents, which are not saved, when it spawns session threads.

            - `BetaManagedAgentsMultiagentInlineAgentsEnabled object`

              The agent can define inline agents.

              - `type: "enabled"`

            - `BetaManagedAgentsMultiagentInlineAgentsDisabled object`

              The agent cannot define inline agents.

              - `type: "disabled"`

          - `predefined_agents: array of BetaManagedAgentsAgentReference`

            Saved agents that this agent can spawn as session threads, each resolved to a specific version.

            - `type: "agent"`

            - `id: string`

            - `version: number`

              format: int32

        - `BetaManagedAgentsMultiagentSubagentsDisabled object`

          The agent cannot spawn session threads.

          - `type: "disabled"`

      - `workflows: BetaManagedAgentsMultiagentWorkflows`

        Whether the agent can start workflow runs.

        - `BetaManagedAgentsMultiagentWorkflowsEnabled object`

          The agent can start workflow runs.

          - `type: "enabled"`

          - `inline_agents: BetaManagedAgentsMultiagentInlineAgents`

            Whether a run's plan can define inline agents, which are not saved.

          - `predefined_agents: array of BetaManagedAgentsAgentReference`

            Saved agents that a run's plan can use, each resolved to a specific version.

            - `type: "agent"`

            - `id: string`

            - `version: number`

              format: int32

        - `BetaManagedAgentsMultiagentWorkflowsDisabled object`

          The agent cannot start workflow runs.

          - `type: "disabled"`

  - `name: string`

  - `skills: array of BetaManagedAgentsAnthropicSkill or BetaManagedAgentsCustomSkill`

    - `BetaManagedAgentsAnthropicSkill object`

      A resolved Anthropic-managed skill.

      - `type: "anthropic"`

      - `skill_id: string`

      - `version: string`

    - `BetaManagedAgentsCustomSkill object`

      A resolved user-created custom skill.

      - `type: "custom"`

      - `skill_id: string`

      - `version: string`

  - `system: string or null`

  - `tools: array of BetaManagedAgentsAgentToolset20260401 or BetaManagedAgentsMCPToolset or BetaManagedAgentsCustomTool`

    - `BetaManagedAgentsAgentToolset20260401 object`

      - `type: "agent_toolset_20260401"`

      - `configs: array of BetaManagedAgentsAgentToolConfig`

        - `BetaManagedAgentsBashToolConfig object`

          Configuration for the bash tool.

          - `type: "bash"`

          - `enabled: boolean`

          - `name: "bash"`

          - `permission_policy: BetaManagedAgentsAlwaysAllowPolicy or BetaManagedAgentsAlwaysAskPolicy or BetaManagedAgentsAutoPolicy`

            Permission policy for tool execution.

            - `BetaManagedAgentsAlwaysAllowPolicy object`

              Tool calls are automatically approved without user confirmation.

              - `type: "always_allow"`

            - `BetaManagedAgentsAlwaysAskPolicy object`

              Tool calls require user confirmation before execution.

              - `type: "always_ask"`

            - `BetaManagedAgentsAutoPolicy object`

              The server evaluates each tool call individually. Based on the tool, its input, and the session content so far, it allows calls it judges safe and denies calls it judges high-risk. If the server cannot reach a judgment, the call evaluates to `ask`, or to `deny` for some causes, such as when the organization is out of credits or has reached a spend limit.

              - `type: "auto"`

        - `BetaManagedAgentsEditToolConfig object`

          Configuration for the edit tool.

          - `type: "edit"`

          - `enabled: boolean`

          - `name: "edit"`

          - `permission_policy: BetaManagedAgentsAlwaysAllowPolicy or BetaManagedAgentsAlwaysAskPolicy or BetaManagedAgentsAutoPolicy`

            Permission policy for tool execution.

            - `BetaManagedAgentsAlwaysAllowPolicy object`

              Tool calls are automatically approved without user confirmation.

            - `BetaManagedAgentsAlwaysAskPolicy object`

              Tool calls require user confirmation before execution.

            - `BetaManagedAgentsAutoPolicy object`

              The server evaluates each tool call individually. Based on the tool, its input, and the session content so far, it allows calls it judges safe and denies calls it judges high-risk. If the server cannot reach a judgment, the call evaluates to `ask`, or to `deny` for some causes, such as when the organization is out of credits or has reached a spend limit.

        - `BetaManagedAgentsReadToolConfig object`

          Configuration for the read tool.

          - `type: "read"`

          - `enabled: boolean`

          - `name: "read"`

          - `permission_policy: BetaManagedAgentsAlwaysAllowPolicy or BetaManagedAgentsAlwaysAskPolicy or BetaManagedAgentsAutoPolicy`

            Permission policy for tool execution.

            - `BetaManagedAgentsAlwaysAllowPolicy object`

              Tool calls are automatically approved without user confirmation.

            - `BetaManagedAgentsAlwaysAskPolicy object`

              Tool calls require user confirmation before execution.

            - `BetaManagedAgentsAutoPolicy object`

              The server evaluates each tool call individually. Based on the tool, its input, and the session content so far, it allows calls it judges safe and denies calls it judges high-risk. If the server cannot reach a judgment, the call evaluates to `ask`, or to `deny` for some causes, such as when the organization is out of credits or has reached a spend limit.

        - `BetaManagedAgentsWriteToolConfig object`

          Configuration for the write tool.

          - `type: "write"`

          - `enabled: boolean`

          - `name: "write"`

          - `permission_policy: BetaManagedAgentsAlwaysAllowPolicy or BetaManagedAgentsAlwaysAskPolicy or BetaManagedAgentsAutoPolicy`

            Permission policy for tool execution.

            - `BetaManagedAgentsAlwaysAllowPolicy object`

              Tool calls are automatically approved without user confirmation.

            - `BetaManagedAgentsAlwaysAskPolicy object`

              Tool calls require user confirmation before execution.

            - `BetaManagedAgentsAutoPolicy object`

              The server evaluates each tool call individually. Based on the tool, its input, and the session content so far, it allows calls it judges safe and denies calls it judges high-risk. If the server cannot reach a judgment, the call evaluates to `ask`, or to `deny` for some causes, such as when the organization is out of credits or has reached a spend limit.

        - `BetaManagedAgentsGlobToolConfig object`

          Configuration for the glob tool.

          - `type: "glob"`

          - `enabled: boolean`

          - `name: "glob"`

          - `permission_policy: BetaManagedAgentsAlwaysAllowPolicy or BetaManagedAgentsAlwaysAskPolicy or BetaManagedAgentsAutoPolicy`

            Permission policy for tool execution.

            - `BetaManagedAgentsAlwaysAllowPolicy object`

              Tool calls are automatically approved without user confirmation.

            - `BetaManagedAgentsAlwaysAskPolicy object`

              Tool calls require user confirmation before execution.

            - `BetaManagedAgentsAutoPolicy object`

              The server evaluates each tool call individually. Based on the tool, its input, and the session content so far, it allows calls it judges safe and denies calls it judges high-risk. If the server cannot reach a judgment, the call evaluates to `ask`, or to `deny` for some causes, such as when the organization is out of credits or has reached a spend limit.

        - `BetaManagedAgentsGrepToolConfig object`

          Configuration for the grep tool.

          - `type: "grep"`

          - `enabled: boolean`

          - `name: "grep"`

          - `permission_policy: BetaManagedAgentsAlwaysAllowPolicy or BetaManagedAgentsAlwaysAskPolicy or BetaManagedAgentsAutoPolicy`

            Permission policy for tool execution.

            - `BetaManagedAgentsAlwaysAllowPolicy object`

              Tool calls are automatically approved without user confirmation.

            - `BetaManagedAgentsAlwaysAskPolicy object`

              Tool calls require user confirmation before execution.

            - `BetaManagedAgentsAutoPolicy object`

              The server evaluates each tool call individually. Based on the tool, its input, and the session content so far, it allows calls it judges safe and denies calls it judges high-risk. If the server cannot reach a judgment, the call evaluates to `ask`, or to `deny` for some causes, such as when the organization is out of credits or has reached a spend limit.

        - `BetaManagedAgentsWebFetchToolConfig object`

          Configuration for the web_fetch tool.

          - `type: "web_fetch"`

          - `enabled: boolean`

          - `name: "web_fetch"`

          - `permission_policy: BetaManagedAgentsAlwaysAllowPolicy or BetaManagedAgentsAlwaysAskPolicy or BetaManagedAgentsAutoPolicy`

            Permission policy for tool execution.

            - `BetaManagedAgentsAlwaysAllowPolicy object`

              Tool calls are automatically approved without user confirmation.

            - `BetaManagedAgentsAlwaysAskPolicy object`

              Tool calls require user confirmation before execution.

            - `BetaManagedAgentsAutoPolicy object`

              The server evaluates each tool call individually. Based on the tool, its input, and the session content so far, it allows calls it judges safe and denies calls it judges high-risk. If the server cannot reach a judgment, the call evaluates to `ask`, or to `deny` for some causes, such as when the organization is out of credits or has reached a spend limit.

          - `url_sources: BetaManagedAgentsWebFetchURLSources or null`

            Which sources contribute URLs the tool may fetch, always in the object form. Null when not set, which allows every source.

            - `client_tool_results: BetaManagedAgentsWebFetchURLSourceToolFilter or null`

              Which custom tools' results contribute URLs that may be fetched. Null when not set, which allows every custom tool's results.

              - `BetaManagedAgentsWebFetchURLSourceAll object`

                Every URL from this source may be fetched. This is the default.

                - `type: "all"`

              - `BetaManagedAgentsWebFetchURLSourceNone object`

                This source contributes no URLs that may be fetched.

                - `type: "none"`

              - `BetaManagedAgentsWebFetchURLSourceOnly object`

                Only the named tools' results contribute URLs that may be fetched.

                - `type: "only"`

                - `tools: array of BetaManagedAgentsWebFetchURLSourceToolReference`

                  The tools whose results contribute. Between 1 and 128 entries, each with a unique name. An empty list is rejected; use "none" to exclude every tool's results.

                  - `type: "tool_reference"`

                    Must be "tool_reference".

                  - `name: string`

                    Name of the tool. Matching is exact and case-sensitive.

                    minLength: 1, maxLength: 128

              - `BetaManagedAgentsWebFetchURLSourceExcept object`

                Results from every tool except the named ones contribute URLs that may be fetched.

                - `type: "except"`

                - `tools: array of BetaManagedAgentsWebFetchURLSourceToolReference`

                  The tools whose results do not contribute. Between 1 and 128 entries, each with a unique name. An empty list is rejected; use "all" to include every tool's results.

                  - `type: "tool_reference"`

                    Must be "tool_reference".

                  - `name: string`

                    Name of the tool. Matching is exact and case-sensitive.

                    minLength: 1, maxLength: 128

            - `server_tool_results: BetaManagedAgentsWebFetchURLSourceToolFilter or null`

              Which results from the `web_search` and `web_fetch` tools contribute URLs that may be fetched. Null when not set, which allows both.

            - `user_input: BetaManagedAgentsWebFetchURLSourceUserInput or null`

              Whether URLs in the text of user messages may be fetched. Null when not set, which allows them.

              - `BetaManagedAgentsWebFetchURLSourceAll object`

                Every URL from this source may be fetched. This is the default.

              - `BetaManagedAgentsWebFetchURLSourceNone object`

                This source contributes no URLs that may be fetched.

          - `allowed_domains: optional array of string`

          - `blocked_domains: optional array of string`

          - `max_content_tokens: optional number or null`

            format: int32

        - `BetaManagedAgentsWebSearchToolConfig object`

          Configuration for the web_search tool.

          - `type: "web_search"`

          - `enabled: boolean`

          - `name: "web_search"`

          - `permission_policy: BetaManagedAgentsAlwaysAllowPolicy or BetaManagedAgentsAlwaysAskPolicy or BetaManagedAgentsAutoPolicy`

            Permission policy for tool execution.

            - `BetaManagedAgentsAlwaysAllowPolicy object`

              Tool calls are automatically approved without user confirmation.

            - `BetaManagedAgentsAlwaysAskPolicy object`

              Tool calls require user confirmation before execution.

            - `BetaManagedAgentsAutoPolicy object`

              The server evaluates each tool call individually. Based on the tool, its input, and the session content so far, it allows calls it judges safe and denies calls it judges high-risk. If the server cannot reach a judgment, the call evaluates to `ask`, or to `deny` for some causes, such as when the organization is out of credits or has reached a spend limit.

          - `allowed_domains: optional array of string`

          - `blocked_domains: optional array of string`

          - `user_location: optional BetaManagedAgentsUserLocation or null`

            Approximate user location for search result localization.

            - `type: "approximate"`

              Location precision. Only "approximate" is supported.

            - `city: optional string or null`

              City name.

              minLength: 1, maxLength: 255

            - `country: optional string or null`

              Two-letter ISO 3166-1 country code, uppercase.

              pattern: ^[A-Z]{2}$

            - `region: optional string or null`

              Region or state name.

              minLength: 1, maxLength: 255

            - `timezone: optional string or null`

              IANA timezone identifier, e.g. "America/Los_Angeles".

              minLength: 1, maxLength: 255

      - `default_config: BetaManagedAgentsAgentToolsetDefaultConfig`

        Resolved default configuration for agent tools.

        - `enabled: boolean`

        - `permission_policy: BetaManagedAgentsAlwaysAllowPolicy or BetaManagedAgentsAlwaysAskPolicy or BetaManagedAgentsAutoPolicy`

          Permission policy for tool execution.

          - `BetaManagedAgentsAlwaysAllowPolicy object`

            Tool calls are automatically approved without user confirmation.

          - `BetaManagedAgentsAlwaysAskPolicy object`

            Tool calls require user confirmation before execution.

          - `BetaManagedAgentsAutoPolicy object`

            The server decides each tool call individually. Based on the tool, its input, and the session content so far, it judges whether the call is safe to execute or high-risk: safe calls evaluate to allow and high-risk calls evaluate to deny. A call the server cannot judge evaluates to ask, or to deny for some causes, for example when the organization is out of credits or has reached a spend limit.

    - `BetaManagedAgentsMCPToolset object`

      - `type: "mcp_toolset"`

      - `configs: array of BetaManagedAgentsMCPToolConfig`

        - `enabled: boolean`

        - `name: string`

        - `permission_policy: BetaManagedAgentsAlwaysAllowPolicy or BetaManagedAgentsAlwaysAskPolicy or BetaManagedAgentsAutoPolicy`

          Permission policy for tool execution.

          - `BetaManagedAgentsAlwaysAllowPolicy object`

            Tool calls are automatically approved without user confirmation.

          - `BetaManagedAgentsAlwaysAskPolicy object`

            Tool calls require user confirmation before execution.

          - `BetaManagedAgentsAutoPolicy object`

            The server decides each tool call individually. Based on the tool, its input, and the session content so far, it judges whether the call is safe to execute or high-risk: safe calls evaluate to allow and high-risk calls evaluate to deny. A call the server cannot judge evaluates to ask, or to deny for some causes, for example when the organization is out of credits or has reached a spend limit.

      - `default_config: BetaManagedAgentsMCPToolsetDefaultConfig`

        Resolved default configuration for all tools from an MCP server.

        - `enabled: boolean`

        - `permission_policy: BetaManagedAgentsAlwaysAllowPolicy or BetaManagedAgentsAlwaysAskPolicy or BetaManagedAgentsAutoPolicy`

          Permission policy for tool execution.

          - `BetaManagedAgentsAlwaysAllowPolicy object`

            Tool calls are automatically approved without user confirmation.

          - `BetaManagedAgentsAlwaysAskPolicy object`

            Tool calls require user confirmation before execution.

          - `BetaManagedAgentsAutoPolicy object`

            The server decides each tool call individually. Based on the tool, its input, and the session content so far, it judges whether the call is safe to execute or high-risk: safe calls evaluate to allow and high-risk calls evaluate to deny. A call the server cannot judge evaluates to ask, or to deny for some causes, for example when the organization is out of credits or has reached a spend limit.

      - `mcp_server_name: string`

    - `BetaManagedAgentsCustomTool object`

      A custom tool as returned in API responses.

      - `type: "custom"`

      - `description: string`

      - `input_schema: BetaManagedAgentsCustomToolInputSchema`

        JSON Schema for custom tool input parameters.

        - `type: "object"`

        - `properties: optional map[unknown] or null`

        - `required: optional array of string or null`

      - `name: string`

      - `permission_policy: optional BetaManagedAgentsAlwaysAllowPolicy or BetaManagedAgentsAlwaysAskPolicy or BetaManagedAgentsAutoPolicy`

        Permission policy for this tool. May be absent when none was set, in which case the policy is `always_allow`.

        - `BetaManagedAgentsAlwaysAllowPolicy object`

          Tool calls are automatically approved without user confirmation.

        - `BetaManagedAgentsAlwaysAskPolicy object`

          Tool calls require user confirmation before execution.

        - `BetaManagedAgentsAutoPolicy object`

          The server decides each tool call individually. Based on the tool, its input, and the session content so far, it judges whether the call is safe to execute or high-risk: safe calls evaluate to allow and high-risk calls evaluate to deny. A call the server cannot judge evaluates to ask, or to deny for some causes, for example when the organization is out of credits or has reached a spend limit.

  - `updated_at: string`

    When the agent was last updated, as a timestamp in RFC 3339 format.

    format: date-time

  - `version: number`

    The agent's current version. Starts at 1 and increments when the agent is modified.

    format: int32
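
The `user_location` constraints on the `web_search` tool config can be checked locally before a value is used. This is a minimal sketch covering only `country` and `timezone`; the `user_location` function name is hypothetical, and it assumes the object you build has the same shape as the one returned above.

```bash
# Hypothetical helper: prints a user_location object, or fails on invalid input.
# Usage: user_location COUNTRY TIMEZONE
user_location() {
  # Use the C locale so [A-Z] matches only ASCII uppercase letters.
  local LC_ALL=C
  local country="$1" timezone="$2"

  # country must match the documented pattern ^[A-Z]{2}$.
  if [[ ! "$country" =~ ^[A-Z]{2}$ ]]; then
    echo "country must be two uppercase letters" >&2
    return 1
  fi

  # timezone must be between 1 and 255 characters long.
  if (( ${#timezone} < 1 || ${#timezone} > 255 )); then
    echo "timezone must be 1 to 255 characters" >&2
    return 1
  fi

  # Assumption: timezone is an IANA identifier, so it needs no JSON escaping.
  printf '{"type":"approximate","country":"%s","timezone":"%s"}\n' "$country" "$timezone"
}

user_location US America/Los_Angeles
# {"type":"approximate","country":"US","timezone":"America/Los_Angeles"}
```

The pattern check only confirms the format; it does not confirm that the code is an assigned ISO 3166-1 country code.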

### Example

```bash
curl https://api.anthropic.com/v1/agents \
    -H 'Content-Type: application/json' \
    -H 'anthropic-version: 2026-10-21' \
    -H 'anthropic-beta: managed-agents-2026-04-01' \
    -H "Authorization: Bearer $ANTHROPIC_API_KEY" \
    -d '{
          "model": {
            "id": "claude-opus-5-5",
            "effort": "high",
            "speed": "standard"
          },
          "name": "My First Agent",
          "description": "A general-purpose starter agent.",
          "metadata": {
            "foo": "bar"
          },
          "multiagent": {
            "type": "multiagent_20261001",
            "workflows": {
              "type": "enabled"
            }
          },
          "system": "You are a general-purpose agent that can research, write code, run commands, and use connected tools to complete the user'\''s task end to end.",
          "tools": [
            {
              "type": "agent_toolset_20260401"
            }
          ]
        }'
```

#### Response (200)

```json
{
  "id": "agent_011CZkYpogX7uDKUyvBTophP",
  "archived_at": null,
  "created_at": "2026-03-15T10:00:00Z",
  "description": "A general-purpose starter agent.",
  "execution_identity": {
    "type": "service_account"
  },
  "mcp_servers": [
    {
      "name": "example-mcp",
      "type": "url",
      "url": "https://example-server.modelcontextprotocol.io/sse"
    }
  ],
  "metadata": {
    "foo": "bar"
  },
  "model": {
    "id": "claude-opus-5-5",
    "effort": {
      "type": "low"
    },
    "inference_geo": "inference_geo",
    "speed": "standard"
  },
  "multiagent": null,
  "name": "My First Agent",
  "skills": [
    {
      "skill_id": "xlsx",
      "type": "anthropic",
      "version": "1"
    },
    {
      "skill_id": "skill_011CZkZFNu9hAbo3jZPRgTmx",
      "type": "custom",
      "version": "2"
    }
  ],
  "system": "You are a general-purpose agent that can research, write code, run commands, and use connected tools to complete the user's task end to end.",
  "tools": [
    {
      "configs": [],
      "default_config": {
        "enabled": true,
        "permission_policy": {
          "type": "always_ask"
        }
      },
      "type": "agent_toolset_20260401"
    }
  ],
  "type": "agent",
  "updated_at": "2026-03-15T10:00:00Z",
  "version": 1
}
```
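
Permission policies appear in several places in this response: each toolset's `default_config`, each entry in its `configs`, and directly on custom tools. The sketch below lists them all, assuming `jq` is installed; the `list_permission_policies` name and its output format are hypothetical.

```bash
# Hypothetical helper: reads an agent object on stdin and prints one
# "<scope>:<tool> <policy>" line per policy. Assumes jq is installed.
list_permission_policies() {
  jq -r '
    .tools[]
    | if .type == "custom" then
        # A custom tool with no permission_policy is treated as always_allow.
        "custom:\(.name) \(.permission_policy.type // "always_allow")"
      else
        # Label MCP toolsets by server name and other toolsets by type.
        (.mcp_server_name // .type) as $scope
        | "\($scope):default \(.default_config.permission_policy.type)",
          (.configs[] | "\($scope):\(.name) \(.permission_policy.type)")
      end'
}
```

Piping the response above into `list_permission_policies` prints a single line, `agent_toolset_20260401:default always_ask`, because its `configs` array is empty.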

### Example (Claude Platform on AWS)

```bash
curl https://aws-external-anthropic.$AWS_REGION.api.aws/v1/agents \
    -H 'Content-Type: application/json' \
    -H 'anthropic-version: 2026-10-21' \
    -H 'anthropic-beta: managed-agents-2026-04-01' \
    --aws-sigv4 "aws:amz:$AWS_REGION:aws-external-anthropic" \
    --user "$AWS_ACCESS_KEY_ID:$AWS_SECRET_ACCESS_KEY" \
    -H "x-amz-security-token: $AWS_SESSION_TOKEN" \
    -H "anthropic-workspace-id: $ANTHROPIC_AWS_WORKSPACE_ID" \
    -d '{
          "model": {
            "id": "claude-opus-5-5",
            "effort": "high",
            "speed": "standard"
          },
          "name": "My First Agent",
          "description": "A general-purpose starter agent.",
          "metadata": {
            "foo": "bar"
          },
          "multiagent": {
            "type": "multiagent_20261001",
            "workflows": {
              "type": "enabled"
            }
          },
          "system": "You are a general-purpose agent that can research, write code, run commands, and use connected tools to complete the user'\''s task end to end.",
          "tools": [
            {
              "type": "agent_toolset_20260401"
            }
          ]
        }'
```

### Example (Google Cloud, Anthropic managed)

```bash
curl https://claude.googleapis.com/v1/projects/$ANTHROPIC_GOOGLE_CLOUD_PROJECT/locations/global/workspaces/$ANTHROPIC_GOOGLE_CLOUD_WORKSPACE_ID/invoke/v1/agents \
    -H 'Content-Type: application/json' \
    -H 'anthropic-version: 2026-10-21' \
    -H 'anthropic-beta: managed-agents-2026-04-01' \
    -H "Authorization: Bearer $(gcloud auth application-default print-access-token)" \
    -d '{
          "model": {
            "id": "claude-opus-5-5",
            "effort": "high",
            "speed": "standard"
          },
          "name": "My First Agent",
          "description": "A general-purpose starter agent.",
          "metadata": {
            "foo": "bar"
          },
          "multiagent": {
            "type": "multiagent_20261001",
            "workflows": {
              "type": "enabled"
            }
          },
          "system": "You are a general-purpose agent that can research, write code, run commands, and use connected tools to complete the user'\''s task end to end.",
          "tools": [
            {
              "type": "agent_toolset_20260401"
            }
          ]
        }'
```
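
The three examples send the same request body and differ only in the URL and in authentication and workspace selection. A script that targets more than one platform could select the URL in one place, as in this sketch; the `agents_url` function and the platform labels `anthropic`, `aws`, and `gcp` are hypothetical, while the URLs and environment variables come from the examples above.

```bash
# Hypothetical helper: prints the /v1/agents URL for a platform label.
# ${VAR:?} aborts with an error when a required variable is unset or empty.
agents_url() {
  case "$1" in
    anthropic)
      echo "https://api.anthropic.com/v1/agents"
      ;;
    aws)
      echo "https://aws-external-anthropic.${AWS_REGION:?}.api.aws/v1/agents"
      ;;
    gcp)
      echo "https://claude.googleapis.com/v1/projects/${ANTHROPIC_GOOGLE_CLOUD_PROJECT:?}/locations/global/workspaces/${ANTHROPIC_GOOGLE_CLOUD_WORKSPACE_ID:?}/invoke/v1/agents"
      ;;
    *)
      echo "unknown platform: $1" >&2
      return 1
      ;;
  esac
}

agents_url anthropic
# https://api.anthropic.com/v1/agents
```

The authentication and workspace flags still have to match the platform, as shown in each example.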

## List Agents

**GET** `/v1/agents`

List Agents

### Query parameters

- `"created_at[gte]": optional string`

  Return agents created at or after this time.

  format: date-time

- `"created_at[lte]": optional string`

  Return agents created at or before this time.

  format: date-time

- `include_archived: optional boolean`

  Include archived agents in results. Defaults to `false`.

- `limit: optional number`

  Maximum results per page. Default 20, maximum 100.

  format: int32, maximum: 100

- `page: optional string`

  Opaque pagination cursor from a previous response.
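
These parameters can be combined in one request. The sketch below fetches one page of agents created at or after a given time, reusing the headers from the Create Agent example; the `list_agents` function name is hypothetical, and it assumes you pass in the cursor taken from the previous response.

```bash
# Hypothetical helper: fetches one page of agents.
# Usage: list_agents CREATED_SINCE [CURSOR]
list_agents() {
  local since="$1" cursor="${2:-}"

  # --data-urlencode encodes only the value, so the brackets in the
  # name created_at[gte] are percent-encoded by hand.
  local query=(
    --data-urlencode "created_at%5Bgte%5D=$since"
    --data-urlencode "include_archived=true"
    --data-urlencode "limit=100"
  )

  # Omit page for the first request; send the opaque cursor unchanged afterward.
  if [[ -n "$cursor" ]]; then
    query+=(--data-urlencode "page=$cursor")
  fi

  # --get sends the data as a query string on a GET request.
  curl --get https://api.anthropic.com/v1/agents "${query[@]}" \
      -H 'anthropic-version: 2026-10-21' \
      -H 'anthropic-beta: managed-agents-2026-04-01' \
      -H "Authorization: Bearer $ANTHROPIC_API_KEY"
}
```

For example, `list_agents 2026-03-01T00:00:00Z` requests the first page, and passing the cursor as a second argument requests a later one.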

### Headers

- `"anthropic-version": optional string`

  The version of the Claude API you want to use.

  Read more about versioning and our version history [here](https://platform.claude.com/docs/en/api/versioning?sdk=http).

- `"anthropic-beta": optional array of AnthropicBeta`

  This endpoint is in beta: requests must send `managed-agents-2026-04-01` in this header.

  - `string`

  - `"computer-use-2024-10-22"`

  - `"computer-use-2025-01-24"`

  - `"output-128k-2025-02-19"`

  - `"mcp-client-2025-04-04"`

  - `"mcp-client-2025-11-20"`

  - `"dev-full-thinking-2025-05-14"`

  - `"interleaved-thinking-2025-05-14"`

  - `"code-execution-2025-05-22"`

  - `"context-1m-2025-08-07"`

  - `"context-management-2025-06-27"`

  - `"model-context-window-exceeded-2025-08-26"`

  - `"fast-mode-2026-02-01"`

  - `"output-300k-2026-03-24"`

  - `"user-profiles-2026-03-24"`

  - `"user-profiles-2026-08-18"`

  - `"user-profiles-2026-09-04"`

  - `"advisor-tool-2026-03-01"`

  - `"managed-agents-2026-04-01"`

  - `"dreaming-2026-04-21"`

  - `"thinking-token-count-2026-05-13"`

  - `"server-side-fallback-2026-06-01"`

  - `"server-side-fallback-2026-07-01"`

  - `"fallback-credit-2026-06-01"`

  - `"fallback-credit-2026-07-01"`

  - `"agent-memory-2026-07-22"`

  - `"mid-conversation-tool-changes-2026-07-01"`

  - `"compact-2026-01-12"`

  - `"computer-use-2025-11-24"`

  - `"mcp-tunnels-2026-06-22"`

  - `"structured-outputs-2025-11-13"`

  - `"task-budgets-2026-03-13"`

  - `"thinking-display-updates-2026-08-18"`

  - `"mid-conversation-output-config-2026-07-01"`

  - `"thinking-binding-controls-2026-08-01"`

  - `"mid-conversation-system-clear-at-2026-08-21"`

  - `"compact-2026-09-04"`

  - `"inline-tools-2026-09-15"`

  - `"mcp-client-2026-09-15"`

  - `"ce-plugins-2026-09-01"`

  - `"spend-limit-reads-2026-09-26"`

  - `"telemetry-destinations-2026-08-11"`

  - `"webhooks-2026-10-07"`

  - `"admin-user-sign-out-2026-10-08"`

  - `"message-threads-2026-08-12"`

  - `"analytics-usage-cost-2026-08-24"`

  - `"experimental-claude-tag-2026-10-21"`

  - `"admin-ip-allowlist-2026-10-22"`

  - `"ce-claude-code-managed-settings-2026-10-06"`

  - `"ce-connectors-2026-09-16"`

  - `"ce-project-tags-2026-10-09"`

  - `"efs-2026-10-01"`

  - `"google-managed-data-controls-2026-09-01"`

  - `"mcp-client-2026-11-21"`

  - `"platform-efs-attestation-2026-11-05"`

  - `"resumption-2026-10-08"`

  - `"thinking-display-titles-2026-12-01"`

  - `"user-profiles-billing-2026-10-01"`

- `"anthropic-workspace-id": optional string`

  Optional header to select the Workspace for this request. The value is a Workspace ID (for example, `wrkspc_011CZkZaBF1tNoB5wlCeusgy`).

  Only needed for credentials that can act on more than one Workspace. A credential that belongs to a specific Workspace may omit it; if sent, it must match that Workspace.
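
The header rules above can be sketched as follows: `managed-agents-2026-04-01` is always sent, and `anthropic-workspace-id` is sent only when a Workspace ID is given. The `list_agents_with_headers` name is hypothetical, and sending multiple beta values as one comma-separated header is an assumption not stated on this page.

```bash
# Hypothetical helper: lists agents with optional Workspace and beta headers.
# Usage: list_agents_with_headers WORKSPACE_ID [EXTRA_BETA...]
# Pass an empty string as WORKSPACE_ID to omit the Workspace header.
list_agents_with_headers() {
  local workspace_id="$1"
  shift

  # The required beta comes first. Assumption: values are joined with commas.
  local betas=("managed-agents-2026-04-01" "$@")
  local IFS=,
  local headers=(
    -H 'anthropic-version: 2026-10-21'
    -H "anthropic-beta: ${betas[*]}"
    -H "Authorization: Bearer $ANTHROPIC_API_KEY"
  )

  # Needed only for credentials that can act on more than one Workspace.
  if [[ -n "$workspace_id" ]]; then
    headers+=(-H "anthropic-workspace-id: $workspace_id")
  fi

  curl https://api.anthropic.com/v1/agents "${headers[@]}"
}
```

For example, `list_agents_with_headers wrkspc_011CZkZaBF1tNoB5wlCeusgy` selects that Workspace and sends only the required beta.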

### Returns

- `data: array of BetaManagedAgentsAgent`

  List of agents.

  - `type: "agent"`

  - `id: string`

  - `archived_at: string or null`

    When the agent was archived. Null if not archived.

    format: date-time

  - `created_at: string`

    When the agent was created, as a timestamp in RFC 3339 format.

    format: date-time

  - `description: string or null`

  - `execution_identity: BetaManagedAgentsExecutionIdentity`

    Execution principal for runs of this agent. Always present; `{"type": "service_account"}` when runs carry no customer-named principal.

    - `BetaManagedAgentsAWSRoleExecutionIdentity object`

      An AWS IAM role principal as returned in API responses.

      - `type: "aws_role"`

      - `role_arn: string`

        The IAM role's ARN.

    - `BetaManagedAgentsServiceAccountExecutionIdentity object`

      The Anthropic-managed service account as returned in API responses.

      - `type: "service_account"`

  - `mcp_servers: array of BetaManagedAgentsMCPServerURLDefinition`

    - `type: "url"`

    - `name: string`

    - `url: string`

  - `metadata: map[string]`

  - `model: BetaManagedAgentsModelConfig`

    Model identifier and configuration.

    - `id: BetaManagedAgentsModel`

      The model that will power your agent.

      See [models](https://docs.anthropic.com/en/docs/models-overview) for additional details and options.

      - `"claude-opus-5-6"`

        Powerful intelligence for coding, knowledge work, and long-running agents

      - `"claude-sonnet-5-6"`

        Efficient model for coding and agents

      - `"claude-fable-5-2"`

        Built for the most ambitious work in coding, enterprise workflows, and the sciences

      - `"claude-haiku-5-5"`

        Fastest model for high-volume, real-time tasks

      - `"claude-sonnet-5-5"`

        Efficient model for coding and agents

      - `"claude-opus-5-5"`

        Powerful intelligence for coding, knowledge work, and long-running agents

      - `"claude-fable-5-1"`

        Frontier intelligence for ambitious tasks across coding, scientific discovery, and enterprise workflows

      - `"claude-sonnet-5"`

        Efficient model for coding and agents

      - `"claude-fable-5"`

        Next generation of intelligence for the hardest knowledge work and coding problems

      - `"claude-opus-5"`

        Powerful intelligence for long-running agents and coding

      - `"claude-opus-4-8"`

        Powerful intelligence for long-running agents and coding

      - `"claude-opus-4-7"`

        Powerful intelligence for long-running agents and coding

      - `"claude-opus-4-6"`

        Powerful intelligence for long-running agents and coding

      - `"claude-sonnet-4-6"`

        Best combination of speed and intelligence

      - `"claude-haiku-4-5"`

      - `"claude-haiku-4-5-20251001"`

      - `"claude-opus-4-5"`

        **Deprecated**: Will reach end-of-life on January 22, 2027. Please migrate to `claude-opus-5-5`. See [model deprecations](https://docs.anthropic.com/en/docs/resources/model-deprecations) for more information.

        Powerful intelligence for long-running agents and coding

      - `"claude-opus-4-5-20251101"`

        **Deprecated**: Will reach end-of-life on January 22, 2027. Please migrate to `claude-opus-5-5`. See [model deprecations](https://docs.anthropic.com/en/docs/resources/model-deprecations) for more information.

        Powerful intelligence for long-running agents and coding

      - `string`

    - `effort: optional BetaManagedAgentsEffortLow or BetaManagedAgentsEffortMedium or BetaManagedAgentsEffortHigh or 2 more`

      How hard Claude works on each inference call. One of `low`, `medium`, `high`, `xhigh`, `max`. Always present; resolved to the per-model default at save time when not supplied.

      - `BetaManagedAgentsEffortLow object`

        Low effort. Favors latency over reasoning depth.

        - `type: "low"`

      - `BetaManagedAgentsEffortMedium object`

        Medium effort. Balances latency and reasoning depth.

        - `type: "medium"`

      - `BetaManagedAgentsEffortHigh object`

        High effort. Favors reasoning depth.

        - `type: "high"`

      - `BetaManagedAgentsEffortXHigh object`

        Extra-high effort. Not all models accept this level.

        - `type: "xhigh"`

      - `BetaManagedAgentsEffortMax object`

        Maximum effort. Favors reasoning depth over latency.

        - `type: "max"`

    - `inference_geo: optional string`

      Geographic region for model inference. When unset, requests fall back to the workspace's `default_inference_geo`.

    - `speed: optional "standard" or "fast"`

      Inference speed mode. `fast` provides significantly faster output token generation at premium pricing. Defaults to `standard`. Not all models support `fast`; invalid combinations are rejected at create time.

      - `"standard"`

      - `"fast"`

  - `multiagent: BetaManagedAgentsMultiagent or null`

    Multiagent orchestration configuration. Null when the agent is single-threaded.

    - `BetaManagedAgentsMultiagentCoordinator object`

      Resolved coordinator topology with a concrete agent roster.

      - `type: "coordinator"`

      - `agents: array of BetaManagedAgentsAgentReference or BetaManagedAgentsAdvisor`

        Agents the coordinator may spawn as session threads, each resolved to a specific version.

        - `BetaManagedAgentsAgentReference object`

          A resolved agent reference with a concrete version.

          - `type: "agent"`

          - `id: string`

          - `version: number`

            format: int32

        - `BetaManagedAgentsAdvisor object`

          Platform advisor roster entry: a model the session's primary thread may consult mid-turn.

          - `type: "advisor"`

          - `model: string`

            The advisor model ID.

    - `BetaManagedAgentsMultiagent20261001 object`

      Resolved multiagent configuration with three members (`advisor`, `subagents`, and `workflows`), each enabled or disabled independently.

      - `type: "multiagent_20261001"`

      - `advisor: BetaManagedAgentsMultiagentAdvisor`

        Whether the session's primary thread can consult an advisor model.

        - `BetaManagedAgentsMultiagentAdvisorEnabled object`

          The session's primary thread can consult `model` mid-turn.

          - `type: "enabled"`

          - `model: string`

            The advisor model ID.

        - `BetaManagedAgentsMultiagentAdvisorDisabled object`

          The agent has no advisor.

          - `type: "disabled"`

      - `subagents: BetaManagedAgentsMultiagentSubagents`

        Whether the agent can spawn session threads.

        - `BetaManagedAgentsMultiagentSubagentsEnabled object`

          The agent can spawn session threads.

          - `type: "enabled"`

          - `inline_agents: BetaManagedAgentsMultiagentInlineAgents`

            Whether the agent can define inline agents, which are not saved, when it spawns session threads.

            - `BetaManagedAgentsMultiagentInlineAgentsEnabled object`

              The agent can define inline agents.

              - `type: "enabled"`

            - `BetaManagedAgentsMultiagentInlineAgentsDisabled object`

              The agent cannot define inline agents.

              - `type: "disabled"`

          - `predefined_agents: array of BetaManagedAgentsAgentReference`

            Saved agents that this agent can spawn as session threads, each resolved to a specific version.

            - `type: "agent"`

            - `id: string`

            - `version: number`

              format: int32

        - `BetaManagedAgentsMultiagentSubagentsDisabled object`

          The agent cannot spawn session threads.

          - `type: "disabled"`

      - `workflows: BetaManagedAgentsMultiagentWorkflows`

        Whether the agent can start workflow runs.

        - `BetaManagedAgentsMultiagentWorkflowsEnabled object`

          The agent can start workflow runs.

          - `type: "enabled"`

          - `inline_agents: BetaManagedAgentsMultiagentInlineAgents`

            Whether a run's plan can define inline agents, which are not saved.

          - `predefined_agents: array of BetaManagedAgentsAgentReference`

            Saved agents that a run's plan can use, each resolved to a specific version.

            - `type: "agent"`

            - `id: string`

            - `version: number`

              format: int32

        - `BetaManagedAgentsMultiagentWorkflowsDisabled object`

          The agent cannot start workflow runs.

          - `type: "disabled"`

  - `name: string`

  - `skills: array of BetaManagedAgentsAnthropicSkill or BetaManagedAgentsCustomSkill`

    - `BetaManagedAgentsAnthropicSkill object`

      A resolved Anthropic-managed skill.

      - `type: "anthropic"`

      - `skill_id: string`

      - `version: string`

    - `BetaManagedAgentsCustomSkill object`

      A resolved user-created custom skill.

      - `type: "custom"`

      - `skill_id: string`

      - `version: string`

  - `system: string or null`

  - `tools: array of BetaManagedAgentsAgentToolset20260401 or BetaManagedAgentsMCPToolset or BetaManagedAgentsCustomTool`

    - `BetaManagedAgentsAgentToolset20260401 object`

      - `type: "agent_toolset_20260401"`

      - `configs: array of BetaManagedAgentsAgentToolConfig`

        - `BetaManagedAgentsBashToolConfig object`

          Configuration for the bash tool.

          - `type: "bash"`

          - `enabled: boolean`

          - `name: "bash"`

          - `permission_policy: BetaManagedAgentsAlwaysAllowPolicy or BetaManagedAgentsAlwaysAskPolicy or BetaManagedAgentsAutoPolicy`

            Permission policy for tool execution.

            - `BetaManagedAgentsAlwaysAllowPolicy object`

              Tool calls are automatically approved without user confirmation.

              - `type: "always_allow"`

            - `BetaManagedAgentsAlwaysAskPolicy object`

              Tool calls require user confirmation before execution.

              - `type: "always_ask"`

            - `BetaManagedAgentsAutoPolicy object`

              The server decides each tool call individually. Based on the tool, its input, and the session content so far, it judges whether the call is safe to execute or high-risk: safe calls evaluate to allow and high-risk calls evaluate to deny. A call the server cannot judge evaluates to ask, or to deny for some causes, for example when the organization is out of credits or has reached a spend limit.

              - `type: "auto"`

        - `BetaManagedAgentsEditToolConfig object`

          Configuration for the edit tool.

          - `type: "edit"`

          - `enabled: boolean`

          - `name: "edit"`

          - `permission_policy: BetaManagedAgentsAlwaysAllowPolicy or BetaManagedAgentsAlwaysAskPolicy or BetaManagedAgentsAutoPolicy`

            Permission policy for tool execution.

            - `BetaManagedAgentsAlwaysAllowPolicy object`

              Tool calls are automatically approved without user confirmation.

            - `BetaManagedAgentsAlwaysAskPolicy object`

              Tool calls require user confirmation before execution.

            - `BetaManagedAgentsAutoPolicy object`

              The server decides each tool call individually. Based on the tool, its input, and the session content so far, it judges whether the call is safe to execute or high-risk: safe calls evaluate to allow and high-risk calls evaluate to deny. A call the server cannot judge evaluates to ask, or to deny for some causes, for example when the organization is out of credits or has reached a spend limit.

        - `BetaManagedAgentsReadToolConfig object`

          Configuration for the read tool.

          - `type: "read"`

          - `enabled: boolean`

          - `name: "read"`

          - `permission_policy: BetaManagedAgentsAlwaysAllowPolicy or BetaManagedAgentsAlwaysAskPolicy or BetaManagedAgentsAutoPolicy`

            Permission policy for tool execution.

            - `BetaManagedAgentsAlwaysAllowPolicy object`

              Tool calls are automatically approved without user confirmation.

            - `BetaManagedAgentsAlwaysAskPolicy object`

              Tool calls require user confirmation before execution.

            - `BetaManagedAgentsAutoPolicy object`

              The server decides each tool call individually. Based on the tool, its input, and the session content so far, it judges whether the call is safe to execute or high-risk: safe calls evaluate to allow and high-risk calls evaluate to deny. A call the server cannot judge evaluates to ask, or to deny for some causes, for example when the organization is out of credits or has reached a spend limit.

        - `BetaManagedAgentsWriteToolConfig object`

          Configuration for the write tool.

          - `type: "write"`

          - `enabled: boolean`

          - `name: "write"`

          - `permission_policy: BetaManagedAgentsAlwaysAllowPolicy or BetaManagedAgentsAlwaysAskPolicy or BetaManagedAgentsAutoPolicy`

            Permission policy for tool execution.

            - `BetaManagedAgentsAlwaysAllowPolicy object`

              Tool calls are automatically approved without user confirmation.

            - `BetaManagedAgentsAlwaysAskPolicy object`

              Tool calls require user confirmation before execution.

            - `BetaManagedAgentsAutoPolicy object`

              The server decides each tool call individually. Based on the tool, its input, and the session content so far, it judges whether the call is safe to execute or high-risk: safe calls evaluate to allow and high-risk calls evaluate to deny. A call the server cannot judge evaluates to ask, or to deny for some causes, for example when the organization is out of credits or has reached a spend limit.

        - `BetaManagedAgentsGlobToolConfig object`

          Configuration for the glob tool.

          - `type: "glob"`

          - `enabled: boolean`

          - `name: "glob"`

          - `permission_policy: BetaManagedAgentsAlwaysAllowPolicy or BetaManagedAgentsAlwaysAskPolicy or BetaManagedAgentsAutoPolicy`

            Permission policy for tool execution.

            - `BetaManagedAgentsAlwaysAllowPolicy object`

              Tool calls are automatically approved without user confirmation.

            - `BetaManagedAgentsAlwaysAskPolicy object`

              Tool calls require user confirmation before execution.

            - `BetaManagedAgentsAutoPolicy object`

              The server decides each tool call individually. Based on the tool, its input, and the session content so far, it judges whether the call is safe to execute or high-risk: safe calls evaluate to allow and high-risk calls evaluate to deny. A call the server cannot judge evaluates to ask, or to deny for some causes, for example when the organization is out of credits or has reached a spend limit.

        - `BetaManagedAgentsGrepToolConfig object`

          Configuration for the grep tool.

          - `type: "grep"`

          - `enabled: boolean`

          - `name: "grep"`

          - `permission_policy: BetaManagedAgentsAlwaysAllowPolicy or BetaManagedAgentsAlwaysAskPolicy or BetaManagedAgentsAutoPolicy`

            Permission policy for tool execution.

            - `BetaManagedAgentsAlwaysAllowPolicy object`

              Tool calls are automatically approved without user confirmation.

            - `BetaManagedAgentsAlwaysAskPolicy object`

              Tool calls require user confirmation before execution.

            - `BetaManagedAgentsAutoPolicy object`

              The server decides each tool call individually. Based on the tool, its input, and the session content so far, it judges whether the call is safe to execute or high-risk: safe calls evaluate to allow and high-risk calls evaluate to deny. A call the server cannot judge evaluates to ask, or to deny for some causes, for example when the organization is out of credits or has reached a spend limit.

        - `BetaManagedAgentsWebFetchToolConfig object`

          Configuration for the web_fetch tool.

          - `type: "web_fetch"`

          - `enabled: boolean`

          - `name: "web_fetch"`

          - `permission_policy: BetaManagedAgentsAlwaysAllowPolicy or BetaManagedAgentsAlwaysAskPolicy or BetaManagedAgentsAutoPolicy`

            Permission policy for tool execution.

            - `BetaManagedAgentsAlwaysAllowPolicy object`

              Tool calls are automatically approved without user confirmation.

            - `BetaManagedAgentsAlwaysAskPolicy object`

              Tool calls require user confirmation before execution.

            - `BetaManagedAgentsAutoPolicy object`

              The server decides each tool call individually. Based on the tool, its input, and the session content so far, it judges whether the call is safe to execute or high-risk: safe calls evaluate to allow and high-risk calls evaluate to deny. A call the server cannot judge evaluates to ask, or to deny for some causes, for example when the organization is out of credits or has reached a spend limit.

          - `url_sources: BetaManagedAgentsWebFetchURLSources or null`

            Which sources contribute URLs the tool may fetch, always in the object form. Null when not set, which allows every source.

            - `client_tool_results: BetaManagedAgentsWebFetchURLSourceToolFilter or null`

              Which custom tools' results contribute URLs that may be fetched. Null when not set, which allows every custom tool's results.

              - `BetaManagedAgentsWebFetchURLSourceAll object`

                Every URL from this source may be fetched. This is the default.

                - `type: "all"`

              - `BetaManagedAgentsWebFetchURLSourceNone object`

                This source contributes no URLs that may be fetched.

                - `type: "none"`

              - `BetaManagedAgentsWebFetchURLSourceOnly object`

                Only the named tools' results contribute URLs that may be fetched.

                - `type: "only"`

                - `tools: array of BetaManagedAgentsWebFetchURLSourceToolReference`

                  The tools whose results contribute. Between 1 and 128 entries, each with a unique name. An empty list is rejected; use "none" to exclude every tool's results.

                  - `type: "tool_reference"`

                    Must be "tool_reference".

                  - `name: string`

                    Name of the tool. Matching is exact and case-sensitive.

                    minLength: 1, maxLength: 128

              - `BetaManagedAgentsWebFetchURLSourceExcept object`

                Every tool's results contribute URLs that may be fetched, except the named tools' results.

                - `type: "except"`

                - `tools: array of BetaManagedAgentsWebFetchURLSourceToolReference`

                  The tools whose results do not contribute. Between 1 and 128 entries, each with a unique name. An empty list is rejected; use "all" to include every tool's results.

                  - `type: "tool_reference"`

                    Must be "tool_reference".

                  - `name: string`

                    Name of the tool. Matching is exact and case-sensitive.

                    minLength: 1, maxLength: 128

            - `server_tool_results: BetaManagedAgentsWebFetchURLSourceToolFilter or null`

              Which of the web_search and web_fetch tools' results contribute URLs that may be fetched. Null when not set, which allows both.

            - `user_input: BetaManagedAgentsWebFetchURLSourceUserInput or null`

              Whether URLs in the text of user messages may be fetched. Null when not set, which allows them.

              - `BetaManagedAgentsWebFetchURLSourceAll object`

                Every URL from this source may be fetched. This is the default.

              - `BetaManagedAgentsWebFetchURLSourceNone object`

                This source contributes no URLs that may be fetched.

          - `allowed_domains: optional array of string`

          - `blocked_domains: optional array of string`

          - `max_content_tokens: optional number or null`

            format: int32

        - `BetaManagedAgentsWebSearchToolConfig object`

          Configuration for the web_search tool.

          - `type: "web_search"`

          - `enabled: boolean`

          - `name: "web_search"`

          - `permission_policy: BetaManagedAgentsAlwaysAllowPolicy or BetaManagedAgentsAlwaysAskPolicy or BetaManagedAgentsAutoPolicy`

            Permission policy for tool execution.

            - `BetaManagedAgentsAlwaysAllowPolicy object`

              Tool calls are automatically approved without user confirmation.

            - `BetaManagedAgentsAlwaysAskPolicy object`

              Tool calls require user confirmation before execution.

            - `BetaManagedAgentsAutoPolicy object`

              The server decides each tool call individually. Using the tool, its input, and the session content so far, it judges whether the call is safe to execute or high-risk: safe calls evaluate to allow, and high-risk calls evaluate to deny. If the server cannot reach a judgment, the call evaluates to ask, or to deny for some causes, such as when the organization is out of credits or has reached a spend limit.

          - `allowed_domains: optional array of string`

          - `blocked_domains: optional array of string`

          - `user_location: optional BetaManagedAgentsUserLocation or null`

            Approximate user location for search result localization.

            - `type: "approximate"`

              Location precision. Only "approximate" is supported.

            - `city: optional string or null`

              City name.

              minLength: 1, maxLength: 255

            - `country: optional string or null`

              Two-letter ISO 3166-1 country code, uppercase.

              pattern: ^[A-Z]{2}$

            - `region: optional string or null`

              Region or state name.

              minLength: 1, maxLength: 255

            - `timezone: optional string or null`

              IANA timezone identifier, e.g. "America/Los_Angeles".

              minLength: 1, maxLength: 255

      - `default_config: BetaManagedAgentsAgentToolsetDefaultConfig`

        Resolved default configuration for agent tools.

        - `enabled: boolean`

        - `permission_policy: BetaManagedAgentsAlwaysAllowPolicy or BetaManagedAgentsAlwaysAskPolicy or BetaManagedAgentsAutoPolicy`

          Permission policy for tool execution.

          - `BetaManagedAgentsAlwaysAllowPolicy object`

            Tool calls are automatically approved without user confirmation.

          - `BetaManagedAgentsAlwaysAskPolicy object`

            Tool calls require user confirmation before execution.

          - `BetaManagedAgentsAutoPolicy object`

            The server decides each tool call individually. Using the tool, its input, and the session content so far, it judges whether the call is safe to execute or high-risk: safe calls evaluate to allow, and high-risk calls evaluate to deny. If the server cannot reach a judgment, the call evaluates to ask, or to deny for some causes, such as when the organization is out of credits or has reached a spend limit.

    - `BetaManagedAgentsMCPToolset object`

      - `type: "mcp_toolset"`

      - `configs: array of BetaManagedAgentsMCPToolConfig`

        - `enabled: boolean`

        - `name: string`

        - `permission_policy: BetaManagedAgentsAlwaysAllowPolicy or BetaManagedAgentsAlwaysAskPolicy or BetaManagedAgentsAutoPolicy`

          Permission policy for tool execution.

          - `BetaManagedAgentsAlwaysAllowPolicy object`

            Tool calls are automatically approved without user confirmation.

          - `BetaManagedAgentsAlwaysAskPolicy object`

            Tool calls require user confirmation before execution.

          - `BetaManagedAgentsAutoPolicy object`

            The server decides each tool call individually. Using the tool, its input, and the session content so far, it judges whether the call is safe to execute or high-risk: safe calls evaluate to allow, and high-risk calls evaluate to deny. If the server cannot reach a judgment, the call evaluates to ask, or to deny for some causes, such as when the organization is out of credits or has reached a spend limit.

      - `default_config: BetaManagedAgentsMCPToolsetDefaultConfig`

        Resolved default configuration for all tools from an MCP server.

        - `enabled: boolean`

        - `permission_policy: BetaManagedAgentsAlwaysAllowPolicy or BetaManagedAgentsAlwaysAskPolicy or BetaManagedAgentsAutoPolicy`

          Permission policy for tool execution.

          - `BetaManagedAgentsAlwaysAllowPolicy object`

            Tool calls are automatically approved without user confirmation.

          - `BetaManagedAgentsAlwaysAskPolicy object`

            Tool calls require user confirmation before execution.

          - `BetaManagedAgentsAutoPolicy object`

            The server decides each tool call individually. Using the tool, its input, and the session content so far, it judges whether the call is safe to execute or high-risk: safe calls evaluate to allow, and high-risk calls evaluate to deny. If the server cannot reach a judgment, the call evaluates to ask, or to deny for some causes, such as when the organization is out of credits or has reached a spend limit.

      - `mcp_server_name: string`

    - `BetaManagedAgentsCustomTool object`

      A custom tool as returned in API responses.

      - `type: "custom"`

      - `description: string`

      - `input_schema: BetaManagedAgentsCustomToolInputSchema`

        JSON Schema for custom tool input parameters.

        - `type: "object"`

        - `properties: optional map[unknown] or null`

        - `required: optional array of string or null`

      - `name: string`

      - `permission_policy: optional BetaManagedAgentsAlwaysAllowPolicy or BetaManagedAgentsAlwaysAskPolicy or BetaManagedAgentsAutoPolicy`

        Permission policy for this tool. May be absent when none was set, which means `always_allow`.

        - `BetaManagedAgentsAlwaysAllowPolicy object`

          Tool calls are automatically approved without user confirmation.

        - `BetaManagedAgentsAlwaysAskPolicy object`

          Tool calls require user confirmation before execution.

        - `BetaManagedAgentsAutoPolicy object`

          The server decides each tool call individually. Using the tool, its input, and the session content so far, it judges whether the call is safe to execute or high-risk: safe calls evaluate to allow, and high-risk calls evaluate to deny. If the server cannot reach a judgment, the call evaluates to ask, or to deny for some causes, such as when the organization is out of credits or has reached a spend limit.

  - `updated_at: string`

    A timestamp in RFC 3339 format.

    format: date-time

  - `version: number`

    The agent's current version. Starts at 1 and increments when the agent is modified.

    format: int32

- `next_page: optional string or null`

  Opaque cursor for the next page. Null when there are no more results.
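
The `permission_policy` and `url_sources` rules described above can be restated as two small lookups. This is a minimal local sketch for reasoning about a returned configuration, not the server's implementation. The function names and the verdict labels (`safe`, `high_risk`, `account_limited`) are hypothetical and are not part of the API.

```bash
# Hypothetical helper: policy_outcome POLICY [VERDICT] -> allow | ask | deny
# An empty POLICY models a custom tool with no policy set (always_allow).
# ASSUMPTION: the VERDICT labels are made up here to stand in for the
# server's judgment under the "auto" policy.
policy_outcome() {
  case "${1:-always_allow}" in
    always_allow) echo allow ;;
    always_ask) echo ask ;;
    auto)
      case "${2:-}" in
        safe) echo allow ;;
        high_risk) echo deny ;;
        account_limited) echo deny ;; # e.g. out of credits, spend limit reached
        *) echo ask ;;                # no judgment reached
      esac
      ;;
    *) echo "unknown policy: $1" >&2; return 1 ;;
  esac
}

# Hypothetical helper: tool_contributes_urls FILTER TOOL [NAME...] -> yes | no
# FILTER is the filter's "type"; an empty FILTER models null (allow all).
# NAME... is the filter's "tools" list.
tool_contributes_urls() {
  filter=$1
  tool=$2
  shift 2
  listed=no
  for name in "$@"; do
    # Exact, case-sensitive comparison.
    if [ "$name" = "$tool" ]; then listed=yes; fi
  done
  case "$filter" in
    "" | all) echo yes ;;
    none) echo no ;;
    only) echo "$listed" ;;
    except) if [ "$listed" = yes ]; then echo no; else echo yes; fi ;;
    *) echo "unknown filter: $filter" >&2; return 1 ;;
  esac
}

policy_outcome auto high_risk                      # deny
tool_contributes_urls only web_search web_search   # yes
tool_contributes_urls only Web_Search web_search   # no (case differs)
```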

### Example

```bash
curl https://api.anthropic.com/v1/agents \
    -H 'anthropic-version: 2026-10-21' \
    -H 'anthropic-beta: managed-agents-2026-04-01' \
    -H "Authorization: Bearer $ANTHROPIC_API_KEY"
```

#### Response (200)

```json
{
  "data": [
    {
      "id": "agent_011CZkYpogX7uDKUyvBTophP",
      "archived_at": null,
      "created_at": "2026-03-15T10:00:00Z",
      "description": "A general-purpose starter agent.",
      "execution_identity": {
        "type": "service_account"
      },
      "mcp_servers": [
        {
          "name": "example-mcp",
          "type": "url",
          "url": "https://example-server.modelcontextprotocol.io/sse"
        }
      ],
      "metadata": {
        "foo": "bar"
      },
      "model": {
        "id": "claude-opus-5-5",
        "effort": {
          "type": "low"
        },
        "inference_geo": "inference_geo",
        "speed": "standard"
      },
      "multiagent": null,
      "name": "My First Agent",
      "skills": [
        {
          "skill_id": "xlsx",
          "type": "anthropic",
          "version": "1"
        },
        {
          "skill_id": "skill_011CZkZFNu9hAbo3jZPRgTmx",
          "type": "custom",
          "version": "2"
        }
      ],
      "system": "You are a general-purpose agent that can research, write code, run commands, and use connected tools to complete the user's task end to end.",
      "tools": [
        {
          "configs": [],
          "default_config": {
            "enabled": true,
            "permission_policy": {
              "type": "always_ask"
            }
          },
          "type": "agent_toolset_20260401"
        }
      ],
      "type": "agent",
      "updated_at": "2026-03-15T10:00:00Z",
      "version": 1
    }
  ],
  "next_page": "next_page"
}
```
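
A single response holds one page of agents, so a full listing means following `next_page` until it is null. The following is a minimal sketch, assuming the cursor is sent back in a query parameter named `page` (check the endpoint's query parameters before relying on that name). The helper function names are hypothetical.

```bash
# Hypothetical helper: fetch_page CURSOR prints one page of GET /v1/agents.
# ASSUMPTION: the cursor query parameter is named "page".
fetch_page() {
  if [ -n "$1" ]; then
    # The cursor is opaque, so let curl URL-encode it into the query string.
    set -- -G --data-urlencode "page=$1"
  else
    set --
  fi
  curl -sS --fail "$@" https://api.anthropic.com/v1/agents \
    -H 'anthropic-version: 2026-10-21' \
    -H 'anthropic-beta: managed-agents-2026-04-01' \
    -H "Authorization: Bearer $ANTHROPIC_API_KEY"
}

# Print the next_page string from JSON on stdin; print nothing when it is null.
# ASSUMPTION: no other key in the response (e.g. in metadata) is "next_page".
next_cursor() {
  sed -n 's/.*"next_page": *"\([^"]*\)".*/\1/p' | tail -n 1
}

# Print every page in order, stopping once there is no cursor.
list_all_pages() {
  cursor=""
  while :; do
    page=$(fetch_page "$cursor") || return 1
    printf '%s\n' "$page"
    cursor=$(printf '%s\n' "$page" | next_cursor)
    [ -n "$cursor" ] || break
  done
}

# Usage (makes network requests): list_all_pages > agents_pages.json
```

The `sed` extraction keeps the sketch free of dependencies. Where `jq` is available, `jq -r '.next_page // empty'` reads only the top-level field and is the more robust choice.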

### Example (Claude Platform on AWS)

```bash
curl https://aws-external-anthropic.$AWS_REGION.api.aws/v1/agents \
    -H 'anthropic-version: 2026-10-21' \
    -H 'anthropic-beta: managed-agents-2026-04-01' \
    --aws-sigv4 "aws:amz:$AWS_REGION:aws-external-anthropic" \
    --user "$AWS_ACCESS_KEY_ID:$AWS_SECRET_ACCESS_KEY" \
    -H "x-amz-security-token: $AWS_SESSION_TOKEN" \
    -H "anthropic-workspace-id: $ANTHROPIC_AWS_WORKSPACE_ID"
```

### Example (Google Cloud, Anthropic managed)

```bash
curl https://claude.googleapis.com/v1/projects/$ANTHROPIC_GOOGLE_CLOUD_PROJECT/locations/global/workspaces/$ANTHROPIC_GOOGLE_CLOUD_WORKSPACE_ID/invoke/v1/agents \
    -H 'anthropic-version: 2026-10-21' \
    -H 'anthropic-beta: managed-agents-2026-04-01' \
    -H "Authorization: Bearer $(gcloud auth application-default print-access-token)"
```
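
The three examples differ in host, path prefix, and authentication. As a minimal sketch, a script that targets more than one platform could derive the endpoint URL in one place. The URLs and environment variables come from the examples above; the function name and the platform labels (`anthropic`, `aws`, `gcp`) are hypothetical.

```bash
# Hypothetical helper: agents_url PLATFORM prints the /v1/agents URL.
# ASSUMPTION: the platform labels are local names, not API values.
# ${VAR:?} aborts with an error message when VAR is unset or empty.
agents_url() {
  case "$1" in
    anthropic)
      echo "https://api.anthropic.com/v1/agents"
      ;;
    aws)
      echo "https://aws-external-anthropic.${AWS_REGION:?}.api.aws/v1/agents"
      ;;
    gcp)
      echo "https://claude.googleapis.com/v1/projects/${ANTHROPIC_GOOGLE_CLOUD_PROJECT:?}/locations/global/workspaces/${ANTHROPIC_GOOGLE_CLOUD_WORKSPACE_ID:?}/invoke/v1/agents"
      ;;
    *)
      echo "unknown platform: $1" >&2
      return 1
      ;;
  esac
}

agents_url anthropic   # https://api.anthropic.com/v1/agents
```

Authentication still differs per platform (API key, SigV4 signing, or a Google access token), so it is left to the caller.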

## Get Agent

**GET** `/v1/agents/{agent_id}`

Retrieve a single agent, optionally at a specific version.

### Path parameters

- `agent_id: string`

  Unique identifier of the agent to retrieve.

### Query parameters

- `version: optional number`

  Agent version. Omit for the most recent version. Must be at least 1 if specified.

  format: int32
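
The path and query parameters combine into a request URL as in this minimal sketch, which checks locally that `version` is an integer from 1 up to the int32 maximum. The function names are hypothetical, and the agent ID is the sample ID used elsewhere on this page.

```bash
# Hypothetical helper: agent_url AGENT_ID [VERSION] prints the request URL.
agent_url() {
  url="https://api.anthropic.com/v1/agents/$1"
  if [ -n "${2:-}" ]; then
    case "$2" in
      *[!0-9]*) echo "version must be a positive integer" >&2; return 1 ;;
    esac
    if [ "$2" -ge 1 ] && [ "$2" -le 2147483647 ]; then
      url="$url?version=$2"
    else
      echo "version must be between 1 and 2147483647" >&2
      return 1
    fi
  fi
  # Without VERSION, the URL refers to the most recent version.
  printf '%s\n' "$url"
}

# Hypothetical helper: get_agent AGENT_ID [VERSION] (makes a network request).
get_agent() {
  target=$(agent_url "$@") || return 1
  # Quote the URL so the shell does not treat "?" as a glob character.
  curl -sS --fail "$target" \
    -H 'anthropic-version: 2026-10-21' \
    -H 'anthropic-beta: managed-agents-2026-04-01' \
    -H "Authorization: Bearer $ANTHROPIC_API_KEY"
}

agent_url agent_011CZkYpogX7uDKUyvBTophP 1
# https://api.anthropic.com/v1/agents/agent_011CZkYpogX7uDKUyvBTophP?version=1
```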

### Headers

- `"anthropic-version": optional string`

  The version of the Claude API you want to use.

  Read more about [versioning and our version history](https://platform.claude.com/docs/en/api/versioning?sdk=http).

- `"anthropic-beta": optional array of AnthropicBeta`

  This endpoint is in beta: requests must send `managed-agents-2026-04-01` in this header.

  - `string`

  - `"computer-use-2024-10-22"`

  - `"computer-use-2025-01-24"`

  - `"output-128k-2025-02-19"`

  - `"mcp-client-2025-04-04"`

  - `"mcp-client-2025-11-20"`

  - `"dev-full-thinking-2025-05-14"`

  - `"interleaved-thinking-2025-05-14"`

  - `"code-execution-2025-05-22"`

  - `"context-1m-2025-08-07"`

  - `"context-management-2025-06-27"`

  - `"model-context-window-exceeded-2025-08-26"`

  - `"fast-mode-2026-02-01"`

  - `"output-300k-2026-03-24"`

  - `"user-profiles-2026-03-24"`

  - `"user-profiles-2026-08-18"`

  - `"user-profiles-2026-09-04"`

  - `"advisor-tool-2026-03-01"`

  - `"managed-agents-2026-04-01"`

  - `"dreaming-2026-04-21"`

  - `"thinking-token-count-2026-05-13"`

  - `"server-side-fallback-2026-06-01"`

  - `"server-side-fallback-2026-07-01"`

  - `"fallback-credit-2026-06-01"`

  - `"fallback-credit-2026-07-01"`

  - `"agent-memory-2026-07-22"`

  - `"mid-conversation-tool-changes-2026-07-01"`

  - `"compact-2026-01-12"`

  - `"computer-use-2025-11-24"`

  - `"mcp-tunnels-2026-06-22"`

  - `"structured-outputs-2025-11-13"`

  - `"task-budgets-2026-03-13"`

  - `"thinking-display-updates-2026-08-18"`

  - `"mid-conversation-output-config-2026-07-01"`

  - `"thinking-binding-controls-2026-08-01"`

  - `"mid-conversation-system-clear-at-2026-08-21"`

  - `"compact-2026-09-04"`

  - `"inline-tools-2026-09-15"`

  - `"mcp-client-2026-09-15"`

  - `"ce-plugins-2026-09-01"`

  - `"spend-limit-reads-2026-09-26"`

  - `"telemetry-destinations-2026-08-11"`

  - `"webhooks-2026-10-07"`

  - `"admin-user-sign-out-2026-10-08"`

  - `"message-threads-2026-08-12"`

  - `"analytics-usage-cost-2026-08-24"`

  - `"experimental-claude-tag-2026-10-21"`

  - `"admin-ip-allowlist-2026-10-22"`

  - `"ce-claude-code-managed-settings-2026-10-06"`

  - `"ce-connectors-2026-09-16"`

  - `"ce-project-tags-2026-10-09"`

  - `"efs-2026-10-01"`

  - `"google-managed-data-controls-2026-09-01"`

  - `"mcp-client-2026-11-21"`

  - `"platform-efs-attestation-2026-11-05"`

  - `"resumption-2026-10-08"`

  - `"thinking-display-titles-2026-12-01"`

  - `"user-profiles-billing-2026-10-01"`

- `"anthropic-workspace-id": optional string`

  Optional header to select the Workspace for this request. The value is a Workspace ID (for example, `wrkspc_011CZkZaBF1tNoB5wlCeusgy`).

  Only needed for credentials that can act on more than one Workspace. A credential that belongs to a specific Workspace may omit it; if sent, it must match that Workspace.
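
The header rules above can be assembled as in this minimal sketch: the required beta is always present, and the Workspace header is sent only when a Workspace is selected. It assumes multiple betas are joined with commas in one header value; the function name and the `WORKSPACE_ID` variable are hypothetical.

```bash
# Hypothetical helper: request_headers [EXTRA_BETA...] prints one header per line.
request_headers() {
  required="managed-agents-2026-04-01"
  betas=$required
  for beta in "$@"; do
    # ASSUMPTION: array values are comma-separated. Skip a repeat of the required beta.
    if [ "$beta" != "$required" ]; then betas="$betas,$beta"; fi
  done
  printf 'anthropic-version: %s\n' '2026-10-21'
  printf 'anthropic-beta: %s\n' "$betas"
  # WORKSPACE_ID is a hypothetical variable; omit the header when it is empty.
  if [ -n "${WORKSPACE_ID:-}" ]; then
    printf 'anthropic-workspace-id: %s\n' "$WORKSPACE_ID"
  fi
}

request_headers agent-memory-2026-07-22
```

The output can be saved to a file and passed to curl 7.55.0 or later with `-H @headers.txt`, alongside the authentication header.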

### Returns

- `BetaManagedAgentsAgent object`

  A Managed Agents `agent`.

  - `type: "agent"`

  - `id: string`

  - `archived_at: string or null`

    When the agent was archived. Null if not archived.

    format: date-time

  - `created_at: string`

    A timestamp in RFC 3339 format.

    format: date-time

  - `description: string or null`

  - `execution_identity: BetaManagedAgentsExecutionIdentity`

    Execution principal for runs of this agent. Always present; `{"type": "service_account"}` when runs carry no customer-named principal.

    - `BetaManagedAgentsAWSRoleExecutionIdentity object`

      An AWS IAM role principal as returned in API responses.

      - `type: "aws_role"`

      - `role_arn: string`

        The IAM role's ARN.

    - `BetaManagedAgentsServiceAccountExecutionIdentity object`

      The Anthropic-managed service account as returned in API responses.

      - `type: "service_account"`

  - `mcp_servers: array of BetaManagedAgentsMCPServerURLDefinition`

    - `type: "url"`

    - `name: string`

    - `url: string`

  - `metadata: map[string]`

  - `model: BetaManagedAgentsModelConfig`

    Model identifier and configuration.

    - `id: BetaManagedAgentsModel`

      The model that will power your agent.

      See [models](https://docs.anthropic.com/en/docs/models-overview) for additional details and options.

      - `"claude-opus-5-6"`

        Powerful intelligence for coding, knowledge work, and long-running agents

      - `"claude-sonnet-5-6"`

        Efficient model for coding and agents

      - `"claude-fable-5-2"`

        Built for the most ambitious work in coding, enterprise workflows, and the sciences

      - `"claude-haiku-5-5"`

        Fastest model for high-volume, real-time tasks

      - `"claude-sonnet-5-5"`

        Efficient model for coding and agents

      - `"claude-opus-5-5"`

        Powerful intelligence for coding, knowledge work, and long-running agents

      - `"claude-fable-5-1"`

        Frontier intelligence for ambitious tasks across coding, scientific discovery, and enterprise workflows

      - `"claude-sonnet-5"`

        Efficient model for coding and agents

      - `"claude-fable-5"`

        Next generation of intelligence for the hardest knowledge work and coding problems

      - `"claude-opus-5"`

        Powerful intelligence for long-running agents and coding

      - `"claude-opus-4-8"`

        Powerful intelligence for long-running agents and coding

      - `"claude-opus-4-7"`

        Powerful intelligence for long-running agents and coding

      - `"claude-opus-4-6"`

        Powerful intelligence for long-running agents and coding

      - `"claude-sonnet-4-6"`

        Best combination of speed and intelligence

      - `"claude-haiku-4-5"`

      - `"claude-haiku-4-5-20251001"`

      - `"claude-opus-4-5"`

        **Deprecated**: Will reach end-of-life on January 22, 2027. Please migrate to claude-opus-5-5. Visit https://docs.anthropic.com/en/docs/resources/model-deprecations for more information.

        Powerful intelligence for long-running agents and coding

      - `"claude-opus-4-5-20251101"`

        **Deprecated**: Will reach end-of-life on January 22, 2027. Please migrate to claude-opus-5-5. Visit https://docs.anthropic.com/en/docs/resources/model-deprecations for more information.

        Powerful intelligence for long-running agents and coding

      - `string`

    - `effort: optional BetaManagedAgentsEffortLow or BetaManagedAgentsEffortMedium or BetaManagedAgentsEffortHigh or 2 more`

      How hard Claude works on each inference call. One of `low`, `medium`, `high`, `xhigh`, `max`. Always present; resolved to the per-model default at save time when not supplied.

      - `BetaManagedAgentsEffortLow object`

        Low effort. Favors latency over reasoning depth.

        - `type: "low"`

      - `BetaManagedAgentsEffortMedium object`

        Medium effort. Balances latency and reasoning depth.

        - `type: "medium"`

      - `BetaManagedAgentsEffortHigh object`

        High effort. Favors reasoning depth.

        - `type: "high"`

      - `BetaManagedAgentsEffortXHigh object`

        Extra-high effort. Not all models accept this level.

        - `type: "xhigh"`

      - `BetaManagedAgentsEffortMax object`

        Maximum effort. Favors reasoning depth over latency.

        - `type: "max"`

    - `inference_geo: optional string`

      Geographic region for model inference. When unset, requests fall through to the workspace's `default_inference_geo`.

    - `speed: optional "standard" or "fast"`

      Inference speed mode. `fast` provides significantly faster output token generation at premium pricing. Defaults to `standard`. Not all models support `fast`; invalid combinations are rejected at create time.

      - `"standard"`

      - `"fast"`

  - `multiagent: BetaManagedAgentsMultiagent or null`

    Multiagent orchestration configuration. Null when the agent is single-threaded.

    - `BetaManagedAgentsMultiagentCoordinator object`

      Resolved coordinator topology with a concrete agent roster.

      - `type: "coordinator"`

      - `agents: array of BetaManagedAgentsAgentReference or BetaManagedAgentsAdvisor`

        Agents the coordinator may spawn as session threads, each resolved to a specific version.

        - `BetaManagedAgentsAgentReference object`

          A resolved agent reference with a concrete version.

          - `type: "agent"`

          - `id: string`

          - `version: number`

            format: int32

        - `BetaManagedAgentsAdvisor object`

          Platform advisor roster entry: a model the session's primary thread may consult mid-turn.

          - `type: "advisor"`

          - `model: string`

            The advisor model ID.

    - `BetaManagedAgentsMultiagent20261001 object`

      Resolved multiagent configuration with three members (`advisor`, `subagents`, and `workflows`), each enabled or disabled independently.

      - `type: "multiagent_20261001"`

      - `advisor: BetaManagedAgentsMultiagentAdvisor`

        Whether the session's primary thread can consult an advisor model.

        - `BetaManagedAgentsMultiagentAdvisorEnabled object`

          The session's primary thread can consult `model` mid-turn.

          - `type: "enabled"`

          - `model: string`

            The advisor model ID.

        - `BetaManagedAgentsMultiagentAdvisorDisabled object`

          The agent has no advisor.

          - `type: "disabled"`

      - `subagents: BetaManagedAgentsMultiagentSubagents`

        Whether the agent can spawn session threads.

        - `BetaManagedAgentsMultiagentSubagentsEnabled object`

          The agent can spawn session threads.

          - `type: "enabled"`

          - `inline_agents: BetaManagedAgentsMultiagentInlineAgents`

            Whether the agent can define inline agents, which are not saved, when it spawns session threads.

            - `BetaManagedAgentsMultiagentInlineAgentsEnabled object`

              The agent can define inline agents.

              - `type: "enabled"`

            - `BetaManagedAgentsMultiagentInlineAgentsDisabled object`

              The agent cannot define inline agents.

              - `type: "disabled"`

          - `predefined_agents: array of BetaManagedAgentsAgentReference`

            Saved agents that this agent can spawn as session threads, each resolved to a specific version.

            - `type: "agent"`

            - `id: string`

            - `version: number`

              format: int32

        - `BetaManagedAgentsMultiagentSubagentsDisabled object`

          The agent cannot spawn session threads.

          - `type: "disabled"`

      - `workflows: BetaManagedAgentsMultiagentWorkflows`

        Whether the agent can start workflow runs.

        - `BetaManagedAgentsMultiagentWorkflowsEnabled object`

          The agent can start workflow runs.

          - `type: "enabled"`

          - `inline_agents: BetaManagedAgentsMultiagentInlineAgents`

            Whether a run's plan can define inline agents, which are not saved.

          - `predefined_agents: array of BetaManagedAgentsAgentReference`

            Saved agents that a run's plan can use, each resolved to a specific version.

            - `type: "agent"`

            - `id: string`

            - `version: number`

              format: int32

        - `BetaManagedAgentsMultiagentWorkflowsDisabled object`

          The agent cannot start workflow runs.

          - `type: "disabled"`

  - `name: string`

  - `skills: array of BetaManagedAgentsAnthropicSkill or BetaManagedAgentsCustomSkill`

    - `BetaManagedAgentsAnthropicSkill object`

      A resolved Anthropic-managed skill.

      - `type: "anthropic"`

      - `skill_id: string`

      - `version: string`

    - `BetaManagedAgentsCustomSkill object`

      A resolved user-created custom skill.

      - `type: "custom"`

      - `skill_id: string`

      - `version: string`

  - `system: string or null`

  - `tools: array of BetaManagedAgentsAgentToolset20260401 or BetaManagedAgentsMCPToolset or BetaManagedAgentsCustomTool`

    - `BetaManagedAgentsAgentToolset20260401 object`

      - `type: "agent_toolset_20260401"`

      - `configs: array of BetaManagedAgentsAgentToolConfig`

        - `BetaManagedAgentsBashToolConfig object`

          Configuration for the bash tool.

          - `type: "bash"`

          - `enabled: boolean`

          - `name: "bash"`

          - `permission_policy: BetaManagedAgentsAlwaysAllowPolicy or BetaManagedAgentsAlwaysAskPolicy or BetaManagedAgentsAutoPolicy`

            Permission policy for tool execution.

            - `BetaManagedAgentsAlwaysAllowPolicy object`

              Tool calls are automatically approved without user confirmation.

              - `type: "always_allow"`

            - `BetaManagedAgentsAlwaysAskPolicy object`

              Tool calls require user confirmation before execution.

              - `type: "always_ask"`

            - `BetaManagedAgentsAutoPolicy object`

              The server decides each tool call individually. Using the tool, its input, and the session content so far, it judges whether the call is safe to execute or high-risk: safe calls evaluate to allow, and high-risk calls evaluate to deny. If the server cannot reach a judgment, the call evaluates to ask, or to deny for some causes, such as when the organization is out of credits or has reached a spend limit.

              - `type: "auto"`

        - `BetaManagedAgentsEditToolConfig object`

          Configuration for the edit tool.

          - `type: "edit"`

          - `enabled: boolean`

          - `name: "edit"`

          - `permission_policy: BetaManagedAgentsAlwaysAllowPolicy or BetaManagedAgentsAlwaysAskPolicy or BetaManagedAgentsAutoPolicy`

            Permission policy for tool execution.

            - `BetaManagedAgentsAlwaysAllowPolicy object`

              Tool calls are automatically approved without user confirmation.

            - `BetaManagedAgentsAlwaysAskPolicy object`

              Tool calls require user confirmation before execution.

            - `BetaManagedAgentsAutoPolicy object`

              The server decides each tool call individually. Using the tool, its input, and the session content so far, it judges whether the call is safe to execute or high-risk: safe calls evaluate to allow, and high-risk calls evaluate to deny. If the server cannot reach a judgment, the call evaluates to ask, or to deny for some causes, such as when the organization is out of credits or has reached a spend limit.

        - `BetaManagedAgentsReadToolConfig object`

          Configuration for the read tool.

          - `type: "read"`

          - `enabled: boolean`

          - `name: "read"`

          - `permission_policy: BetaManagedAgentsAlwaysAllowPolicy or BetaManagedAgentsAlwaysAskPolicy or BetaManagedAgentsAutoPolicy`

            Permission policy for tool execution.

            - `BetaManagedAgentsAlwaysAllowPolicy object`

              Tool calls are automatically approved without user confirmation.

            - `BetaManagedAgentsAlwaysAskPolicy object`

              Tool calls require user confirmation before execution.

            - `BetaManagedAgentsAutoPolicy object`

              The server decides each tool call individually. Using the tool, its input, and the session content so far, it judges whether the call is safe to execute or high-risk: safe calls evaluate to allow, and high-risk calls evaluate to deny. If the server cannot reach a judgment, the call evaluates to ask, or to deny for some causes, such as when the organization is out of credits or has reached a spend limit.

        - `BetaManagedAgentsWriteToolConfig object`

          Configuration for the write tool.

          - `type: "write"`

          - `enabled: boolean`

          - `name: "write"`

          - `permission_policy: BetaManagedAgentsAlwaysAllowPolicy or BetaManagedAgentsAlwaysAskPolicy or BetaManagedAgentsAutoPolicy`

            Permission policy for tool execution.

            - `BetaManagedAgentsAlwaysAllowPolicy object`

              Tool calls are automatically approved without user confirmation.

            - `BetaManagedAgentsAlwaysAskPolicy object`

              Tool calls require user confirmation before execution.

            - `BetaManagedAgentsAutoPolicy object`

              The server decides each tool call individually. Using the tool, its input, and the session content so far, it judges whether the call is safe to execute or high-risk: safe calls evaluate to allow, and high-risk calls evaluate to deny. If the server cannot reach a judgment, the call evaluates to ask, or to deny for some causes, such as when the organization is out of credits or has reached a spend limit.

        - `BetaManagedAgentsGlobToolConfig object`

          Configuration for the glob tool.

          - `type: "glob"`

          - `enabled: boolean`

          - `name: "glob"`

          - `permission_policy: BetaManagedAgentsAlwaysAllowPolicy or BetaManagedAgentsAlwaysAskPolicy or BetaManagedAgentsAutoPolicy`

            Permission policy for tool execution.

            - `BetaManagedAgentsAlwaysAllowPolicy object`

              Tool calls are automatically approved without user confirmation.

            - `BetaManagedAgentsAlwaysAskPolicy object`

              Tool calls require user confirmation before execution.

            - `BetaManagedAgentsAutoPolicy object`

              The server decides each tool call individually. Using the tool, its input, and the session content so far, it judges whether the call is safe to execute or high-risk: safe calls evaluate to allow, and high-risk calls evaluate to deny. If the server cannot reach a judgment, the call evaluates to ask, or to deny for some causes, such as when the organization is out of credits or has reached a spend limit.

        - `BetaManagedAgentsGrepToolConfig object`

          Configuration for the grep tool.

          - `type: "grep"`

          - `enabled: boolean`

          - `name: "grep"`

          - `permission_policy: BetaManagedAgentsAlwaysAllowPolicy or BetaManagedAgentsAlwaysAskPolicy or BetaManagedAgentsAutoPolicy`

            Permission policy for tool execution.

            - `BetaManagedAgentsAlwaysAllowPolicy object`

              Tool calls are automatically approved without user confirmation.

            - `BetaManagedAgentsAlwaysAskPolicy object`

              Tool calls require user confirmation before execution.

            - `BetaManagedAgentsAutoPolicy object`

              The server decides each tool call individually. Using the tool, its input, and the session content so far, it judges whether the call is safe to execute or high-risk: safe calls evaluate to allow, and high-risk calls evaluate to deny. If the server cannot reach a judgment, the call evaluates to ask, or to deny for some causes, such as when the organization is out of credits or has reached a spend limit.

        - `BetaManagedAgentsWebFetchToolConfig object`

          Configuration for the web_fetch tool.

          - `type: "web_fetch"`

          - `enabled: boolean`

          - `name: "web_fetch"`

          - `permission_policy: BetaManagedAgentsAlwaysAllowPolicy or BetaManagedAgentsAlwaysAskPolicy or BetaManagedAgentsAutoPolicy`

            Permission policy for tool execution.

            - `BetaManagedAgentsAlwaysAllowPolicy object`

              Tool calls are automatically approved without user confirmation.

            - `BetaManagedAgentsAlwaysAskPolicy object`

              Tool calls require user confirmation before execution.

            - `BetaManagedAgentsAutoPolicy object`

              The server decides each tool call individually. From the tool, its input, and the session content so far, it judges the call either safe to execute or high-risk, then allows safe calls and denies high-risk ones. If the server cannot reach a judgment, the call evaluates to ask, or for some causes to deny (for example, when the organization is out of credits or has reached a spend limit).

          - `url_sources: BetaManagedAgentsWebFetchURLSources or null`

            Which sources contribute URLs the tool may fetch, always in the object form. Null when not set, which allows every source.

            - `client_tool_results: BetaManagedAgentsWebFetchURLSourceToolFilter or null`

              Which custom tools' results contribute URLs that may be fetched. Null when not set, which allows every custom tool's results.

              - `BetaManagedAgentsWebFetchURLSourceAll object`

                Every URL from this source may be fetched. This is the default.

                - `type: "all"`

              - `BetaManagedAgentsWebFetchURLSourceNone object`

                This source contributes no URLs that may be fetched.

                - `type: "none"`

              - `BetaManagedAgentsWebFetchURLSourceOnly object`

                Only the named tools' results contribute URLs that may be fetched.

                - `type: "only"`

                - `tools: array of BetaManagedAgentsWebFetchURLSourceToolReference`

                  The tools whose results contribute. Between 1 and 128 entries, each with a different name. An empty list is rejected; use "none" to exclude every tool's results.

                  - `type: "tool_reference"`

                    Must be "tool_reference".

                  - `name: string`

                    Name of the tool. Matching is exact and case-sensitive.

                    minLength: 1, maxLength: 128

              - `BetaManagedAgentsWebFetchURLSourceExcept object`

                Every tool's results contribute URLs that may be fetched, except the named tools' results.

                - `type: "except"`

                - `tools: array of BetaManagedAgentsWebFetchURLSourceToolReference`

                  The tools whose results do not contribute. Between 1 and 128 entries, each with a different name. An empty list is rejected; use "all" to include every tool's results.

                  - `type: "tool_reference"`

                    Must be "tool_reference".

                  - `name: string`

                    Name of the tool. Matching is exact and case-sensitive.

                    minLength: 1, maxLength: 128

            - `server_tool_results: BetaManagedAgentsWebFetchURLSourceToolFilter or null`

              Which of the web_search and web_fetch tools' results contribute URLs that may be fetched. Null when not set, which allows both.

            - `user_input: BetaManagedAgentsWebFetchURLSourceUserInput or null`

              Whether URLs in the text of user messages may be fetched. Null when not set, which allows them.

              - `BetaManagedAgentsWebFetchURLSourceAll object`

                Every URL from this source may be fetched. This is the default.

              - `BetaManagedAgentsWebFetchURLSourceNone object`

                This source contributes no URLs that may be fetched.

          - `allowed_domains: optional array of string`

          - `blocked_domains: optional array of string`

          - `max_content_tokens: optional number or null`

            format: int32

        - `BetaManagedAgentsWebSearchToolConfig object`

          Configuration for the web_search tool.

          - `type: "web_search"`

          - `enabled: boolean`

          - `name: "web_search"`

          - `permission_policy: BetaManagedAgentsAlwaysAllowPolicy or BetaManagedAgentsAlwaysAskPolicy or BetaManagedAgentsAutoPolicy`

            Permission policy for tool execution.

            - `BetaManagedAgentsAlwaysAllowPolicy object`

              Tool calls are automatically approved without user confirmation.

            - `BetaManagedAgentsAlwaysAskPolicy object`

              Tool calls require user confirmation before execution.

            - `BetaManagedAgentsAutoPolicy object`

              The server decides each tool call individually. From the tool, its input, and the session content so far, it judges the call either safe to execute or high-risk, then allows safe calls and denies high-risk ones. If the server cannot reach a judgment, the call evaluates to ask, or for some causes to deny (for example, when the organization is out of credits or has reached a spend limit).

          - `allowed_domains: optional array of string`

          - `blocked_domains: optional array of string`

          - `user_location: optional BetaManagedAgentsUserLocation or null`

            Approximate user location for search result localization.

            - `type: "approximate"`

              Location precision. Only "approximate" is supported.

            - `city: optional string or null`

              City name.

              minLength: 1, maxLength: 255

            - `country: optional string or null`

              Two-letter ISO 3166-1 country code, uppercase.

              pattern: ^[A-Z]{2}$

            - `region: optional string or null`

              Region or state name.

              minLength: 1, maxLength: 255

            - `timezone: optional string or null`

              IANA timezone identifier, e.g. "America/Los_Angeles".

              minLength: 1, maxLength: 255

      - `default_config: BetaManagedAgentsAgentToolsetDefaultConfig`

        Resolved default configuration for agent tools.

        - `enabled: boolean`

        - `permission_policy: BetaManagedAgentsAlwaysAllowPolicy or BetaManagedAgentsAlwaysAskPolicy or BetaManagedAgentsAutoPolicy`

          Permission policy for tool execution.

          - `BetaManagedAgentsAlwaysAllowPolicy object`

            Tool calls are automatically approved without user confirmation.

          - `BetaManagedAgentsAlwaysAskPolicy object`

            Tool calls require user confirmation before execution.

          - `BetaManagedAgentsAutoPolicy object`

            The server decides each tool call individually. From the tool, its input, and the session content so far, it judges the call either safe to execute or high-risk, then allows safe calls and denies high-risk ones. If the server cannot reach a judgment, the call evaluates to ask, or for some causes to deny (for example, when the organization is out of credits or has reached a spend limit).

    - `BetaManagedAgentsMCPToolset object`

      - `type: "mcp_toolset"`

      - `configs: array of BetaManagedAgentsMCPToolConfig`

        - `enabled: boolean`

        - `name: string`

        - `permission_policy: BetaManagedAgentsAlwaysAllowPolicy or BetaManagedAgentsAlwaysAskPolicy or BetaManagedAgentsAutoPolicy`

          Permission policy for tool execution.

          - `BetaManagedAgentsAlwaysAllowPolicy object`

            Tool calls are automatically approved without user confirmation.

          - `BetaManagedAgentsAlwaysAskPolicy object`

            Tool calls require user confirmation before execution.

          - `BetaManagedAgentsAutoPolicy object`

            The server decides each tool call individually. From the tool, its input, and the session content so far, it judges the call either safe to execute or high-risk, then allows safe calls and denies high-risk ones. If the server cannot reach a judgment, the call evaluates to ask, or for some causes to deny (for example, when the organization is out of credits or has reached a spend limit).

      - `default_config: BetaManagedAgentsMCPToolsetDefaultConfig`

        Resolved default configuration for all tools from an MCP server.

        - `enabled: boolean`

        - `permission_policy: BetaManagedAgentsAlwaysAllowPolicy or BetaManagedAgentsAlwaysAskPolicy or BetaManagedAgentsAutoPolicy`

          Permission policy for tool execution.

          - `BetaManagedAgentsAlwaysAllowPolicy object`

            Tool calls are automatically approved without user confirmation.

          - `BetaManagedAgentsAlwaysAskPolicy object`

            Tool calls require user confirmation before execution.

          - `BetaManagedAgentsAutoPolicy object`

            The server decides each tool call individually. From the tool, its input, and the session content so far, it judges the call either safe to execute or high-risk, then allows safe calls and denies high-risk ones. If the server cannot reach a judgment, the call evaluates to ask, or for some causes to deny (for example, when the organization is out of credits or has reached a spend limit).

      - `mcp_server_name: string`

    - `BetaManagedAgentsCustomTool object`

      A custom tool as returned in API responses.

      - `type: "custom"`

      - `description: string`

      - `input_schema: BetaManagedAgentsCustomToolInputSchema`

        JSON Schema for custom tool input parameters.

        - `type: "object"`

        - `properties: optional map[unknown] or null`

        - `required: optional array of string or null`

      - `name: string`

      - `permission_policy: optional BetaManagedAgentsAlwaysAllowPolicy or BetaManagedAgentsAlwaysAskPolicy or BetaManagedAgentsAutoPolicy`

        Permission policy for this tool. May be absent when none was set, which is equivalent to `always_allow`.

        - `BetaManagedAgentsAlwaysAllowPolicy object`

          Tool calls are automatically approved without user confirmation.

        - `BetaManagedAgentsAlwaysAskPolicy object`

          Tool calls require user confirmation before execution.

        - `BetaManagedAgentsAutoPolicy object`

          The server decides each tool call individually. From the tool, its input, and the session content so far, it judges the call either safe to execute or high-risk, then allows safe calls and denies high-risk ones. If the server cannot reach a judgment, the call evaluates to ask, or for some causes to deny (for example, when the organization is out of credits or has reached a spend limit).

  - `updated_at: string`

    A timestamp in RFC 3339 format.

    format: date-time

  - `version: number`

    The agent's current version. Starts at 1 and increments when the agent is modified.

    format: int32
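
The four `url_sources` tool filter types (`all`, `none`, `only`, `except`) can be read as a simple membership test. The sketch below models that test locally and makes no API call. The function `url_source_allows` and the tool name `lookup_docs` are hypothetical, and the server's own validation may check more than this does.

```bash
# Hypothetical local model of a url_sources tool filter (not an API call).
# Usage: url_source_allows FILTER_TYPE TOOL_NAME [LISTED_TOOL...]
# Returns 0 if TOOL_NAME's results contribute fetchable URLs, 1 if they
# do not, and 2 if the filter itself is invalid.
url_source_allows() {
  filter_type=$1
  tool=$2
  shift 2

  case $filter_type in
    all|null) return 0 ;;  # null (not set) allows every tool's results
    none) return 1 ;;
    only|except)
      # The tools list must hold between 1 and 128 entries.
      if [ "$#" -lt 1 ] || [ "$#" -gt 128 ]; then return 2; fi ;;
    *) return 2 ;;
  esac

  # Names are compared exactly, so case matters.
  listed=no
  for name in "$@"; do
    if [ "$name" = "$tool" ]; then listed=yes; fi
  done

  if [ "$filter_type" = only ]; then
    [ "$listed" = yes ]
  else
    [ "$listed" = no ]
  fi
}

# "lookup_docs" is a hypothetical custom tool name.
if url_source_allows only lookup_docs lookup_docs; then
  echo allowed  # prints "allowed"
fi
```

The sketch does not check that the listed names are distinct, which the API also requires.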

### Example

```bash
curl https://api.anthropic.com/v1/agents/$AGENT_ID \
    -H 'anthropic-version: 2026-10-21' \
    -H 'anthropic-beta: managed-agents-2026-04-01' \
    -H "Authorization: Bearer $ANTHROPIC_API_KEY"
```

#### Response (200)

```json
{
  "id": "agent_011CZkYpogX7uDKUyvBTophP",
  "archived_at": null,
  "created_at": "2026-03-15T10:00:00Z",
  "description": "A general-purpose starter agent.",
  "execution_identity": {
    "type": "service_account"
  },
  "mcp_servers": [
    {
      "name": "example-mcp",
      "type": "url",
      "url": "https://example-server.modelcontextprotocol.io/sse"
    }
  ],
  "metadata": {
    "foo": "bar"
  },
  "model": {
    "id": "claude-opus-5-5",
    "effort": {
      "type": "low"
    },
    "inference_geo": "inference_geo",
    "speed": "standard"
  },
  "multiagent": null,
  "name": "My First Agent",
  "skills": [
    {
      "skill_id": "xlsx",
      "type": "anthropic",
      "version": "1"
    },
    {
      "skill_id": "skill_011CZkZFNu9hAbo3jZPRgTmx",
      "type": "custom",
      "version": "2"
    }
  ],
  "system": "You are a general-purpose agent that can research, write code, run commands, and use connected tools to complete the user's task end to end.",
  "tools": [
    {
      "configs": [],
      "default_config": {
        "enabled": true,
        "permission_policy": {
          "type": "always_ask"
        }
      },
      "type": "agent_toolset_20260401"
    }
  ],
  "type": "agent",
  "updated_at": "2026-03-15T10:00:00Z",
  "version": 1
}
```
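
In a script, it can help to confirm the `200` status before reading the body. A minimal sketch that wraps the same request; the helper name `get_agent` is hypothetical, and treating every other status as a failure is an assumption.

```bash
# Hypothetical helper: get_agent AGENT_ID OUTPUT_FILE
# Saves the response body to OUTPUT_FILE and fails unless the status is 200.
get_agent() {
  http_status=$(curl -sS -o "$2" -w '%{http_code}' \
      "https://api.anthropic.com/v1/agents/$1" \
      -H 'anthropic-version: 2026-10-21' \
      -H 'anthropic-beta: managed-agents-2026-04-01' \
      -H "Authorization: Bearer $ANTHROPIC_API_KEY") || return 1

  # Assumption: any status other than 200 is treated as a failure.
  if [ "$http_status" != 200 ]; then
    echo "unexpected HTTP status: $http_status" >&2
    return 1
  fi
}
```

With `jq` installed, `get_agent "$AGENT_ID" agent.json && jq .version agent.json` prints the agent's current version.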

### Example (Claude Platform on AWS)

```bash
curl https://aws-external-anthropic.$AWS_REGION.api.aws/v1/agents/$AGENT_ID \
    -H 'anthropic-version: 2026-10-21' \
    -H 'anthropic-beta: managed-agents-2026-04-01' \
    --aws-sigv4 "aws:amz:$AWS_REGION:aws-external-anthropic" \
    --user "$AWS_ACCESS_KEY_ID:$AWS_SECRET_ACCESS_KEY" \
    -H "x-amz-security-token: $AWS_SESSION_TOKEN" \
    -H "anthropic-workspace-id: $ANTHROPIC_AWS_WORKSPACE_ID"
```
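
AWS issues a session token only with temporary credentials, so a script that may also run with long-term keys can add `x-amz-security-token` conditionally. A sketch, assuming the endpoint accepts long-term keys without that header; the helper name `get_agent_aws` is hypothetical.

```bash
# Hypothetical helper: get_agent_aws AGENT_ID
get_agent_aws() {
  # Build the curl argument list in the positional parameters.
  set -- "https://aws-external-anthropic.$AWS_REGION.api.aws/v1/agents/$1" \
      -H 'anthropic-version: 2026-10-21' \
      -H 'anthropic-beta: managed-agents-2026-04-01' \
      --aws-sigv4 "aws:amz:$AWS_REGION:aws-external-anthropic" \
      --user "$AWS_ACCESS_KEY_ID:$AWS_SECRET_ACCESS_KEY" \
      -H "anthropic-workspace-id: $ANTHROPIC_AWS_WORKSPACE_ID"

  # Assumption: the token header is needed only for temporary credentials.
  if [ -n "${AWS_SESSION_TOKEN:-}" ]; then
    set -- "$@" -H "x-amz-security-token: $AWS_SESSION_TOKEN"
  fi

  curl "$@"
}
```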

### Example (Google Cloud, Anthropic managed)

```bash
curl https://claude.googleapis.com/v1/projects/$ANTHROPIC_GOOGLE_CLOUD_PROJECT/locations/global/workspaces/$ANTHROPIC_GOOGLE_CLOUD_WORKSPACE_ID/invoke/v1/agents/$AGENT_ID \
    -H 'anthropic-version: 2026-10-21' \
    -H 'anthropic-beta: managed-agents-2026-04-01' \
    -H "Authorization: Bearer $(gcloud auth application-default print-access-token)"
```
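
The three examples above share the `/v1/agents/{agent_id}` suffix and differ in base URL and authentication. A sketch that factors out the URL part; the helper `agent_url` and the labels `anthropic`, `aws`, and `gcp` are hypothetical, and authentication still has to follow the matching example.

```bash
# Hypothetical helper: agent_url PLATFORM AGENT_ID
# Prints the agent URL for the chosen platform (labels are illustrative).
agent_url() {
  case $1 in
    anthropic)
      base="https://api.anthropic.com" ;;
    aws)
      base="https://aws-external-anthropic.$AWS_REGION.api.aws" ;;
    gcp)
      base="https://claude.googleapis.com/v1/projects/$ANTHROPIC_GOOGLE_CLOUD_PROJECT"
      base="$base/locations/global/workspaces/$ANTHROPIC_GOOGLE_CLOUD_WORKSPACE_ID/invoke" ;;
    *)
      echo "unknown platform: $1" >&2
      return 1 ;;
  esac
  printf '%s/v1/agents/%s\n' "$base" "$2"
}

agent_url anthropic agent_011CZkYpogX7uDKUyvBTophP
# prints https://api.anthropic.com/v1/agents/agent_011CZkYpogX7uDKUyvBTophP
```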

## Update Agent

**POST** `/v1/agents/{agent_id}`

Update Agent

### Path parameters

- `agent_id: string`

  Unique identifier of the agent to update.

### Headers

- `"anthropic-version": optional string`

  The version of the Claude API you want to use.

  Read more about versioning and our version history [here](https://platform.claude.com/docs/en/api/versioning?sdk=http).

- `"anthropic-beta": optional array of AnthropicBeta`

  This endpoint is in beta: requests must send `managed-agents-2026-04-01` in this header.

  - `string`

  - `"computer-use-2024-10-22"`

  - `"computer-use-2025-01-24"`

  - `"output-128k-2025-02-19"`

  - `"mcp-client-2025-04-04"`

  - `"mcp-client-2025-11-20"`

  - `"dev-full-thinking-2025-05-14"`

  - `"interleaved-thinking-2025-05-14"`

  - `"code-execution-2025-05-22"`

  - `"context-1m-2025-08-07"`

  - `"context-management-2025-06-27"`

  - `"model-context-window-exceeded-2025-08-26"`

  - `"fast-mode-2026-02-01"`

  - `"output-300k-2026-03-24"`

  - `"user-profiles-2026-03-24"`

  - `"user-profiles-2026-08-18"`

  - `"user-profiles-2026-09-04"`

  - `"advisor-tool-2026-03-01"`

  - `"managed-agents-2026-04-01"`

  - `"dreaming-2026-04-21"`

  - `"thinking-token-count-2026-05-13"`

  - `"server-side-fallback-2026-06-01"`

  - `"server-side-fallback-2026-07-01"`

  - `"fallback-credit-2026-06-01"`

  - `"fallback-credit-2026-07-01"`

  - `"agent-memory-2026-07-22"`

  - `"mid-conversation-tool-changes-2026-07-01"`

  - `"compact-2026-01-12"`

  - `"computer-use-2025-11-24"`

  - `"mcp-tunnels-2026-06-22"`

  - `"structured-outputs-2025-11-13"`

  - `"task-budgets-2026-03-13"`

  - `"thinking-display-updates-2026-08-18"`

  - `"mid-conversation-output-config-2026-07-01"`

  - `"thinking-binding-controls-2026-08-01"`

  - `"mid-conversation-system-clear-at-2026-08-21"`

  - `"compact-2026-09-04"`

  - `"inline-tools-2026-09-15"`

  - `"mcp-client-2026-09-15"`

  - `"ce-plugins-2026-09-01"`

  - `"spend-limit-reads-2026-09-26"`

  - `"telemetry-destinations-2026-08-11"`

  - `"webhooks-2026-10-07"`

  - `"admin-user-sign-out-2026-10-08"`

  - `"message-threads-2026-08-12"`

  - `"analytics-usage-cost-2026-08-24"`

  - `"experimental-claude-tag-2026-10-21"`

  - `"admin-ip-allowlist-2026-10-22"`

  - `"ce-claude-code-managed-settings-2026-10-06"`

  - `"ce-connectors-2026-09-16"`

  - `"ce-project-tags-2026-10-09"`

  - `"efs-2026-10-01"`

  - `"google-managed-data-controls-2026-09-01"`

  - `"mcp-client-2026-11-21"`

  - `"platform-efs-attestation-2026-11-05"`

  - `"resumption-2026-10-08"`

  - `"thinking-display-titles-2026-12-01"`

  - `"user-profiles-billing-2026-10-01"`

- `"anthropic-workspace-id": optional string`

  Optional header to select the Workspace for this request. The value is a Workspace ID (for example, `wrkspc_011CZkZaBF1tNoB5wlCeusgy`).

  Only needed for credentials that can act on more than one Workspace. A credential that belongs to a specific Workspace may omit it; if sent, it must match that Workspace.
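
The headers above can be combined into one update call that sends `anthropic-workspace-id` only when a Workspace is selected. In this sketch, the helper `update_agent` and the variable `ANTHROPIC_WORKSPACE_ID` are hypothetical, the JSON `Content-Type` header is an assumption, and the version and authorization headers are copied from the other examples on this page.

```bash
# Hypothetical helper: update_agent AGENT_ID JSON_BODY
update_agent() {
  # --data makes curl send a POST request.
  # Assumption: the body is sent as application/json.
  set -- "https://api.anthropic.com/v1/agents/$1" \
      --data "$2" \
      -H 'Content-Type: application/json' \
      -H 'anthropic-version: 2026-10-21' \
      -H 'anthropic-beta: managed-agents-2026-04-01' \
      -H "Authorization: Bearer $ANTHROPIC_API_KEY"

  # ANTHROPIC_WORKSPACE_ID is a hypothetical variable. Set it only for
  # credentials that can act on more than one Workspace.
  if [ -n "${ANTHROPIC_WORKSPACE_ID:-}" ]; then
    set -- "$@" -H "anthropic-workspace-id: $ANTHROPIC_WORKSPACE_ID"
  fi

  curl "$@"
}
```

For example, `update_agent "$AGENT_ID" '{"name": "Renamed Agent"}'` would change the name and omit the other fields.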

### Body parameters
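
The body fields follow different update rules: omit to preserve, clear with `null`, patch, replace in full, or merge. The sample bodies below sketch those rules. The variable names and the `team` metadata key are hypothetical, and `mcp_server_name` is assumed to use the same name in requests as in responses.

```bash
# Variable names are hypothetical; each value is one JSON request body.

# Clear and patch: null clears description, "team" (hypothetical key) is
# upserted, "foo" is deleted, and omitted fields are preserved.
PATCH_BODY='{
  "description": null,
  "metadata": {"team": "docs", "foo": null}
}'

# Model object: inference_geo is omitted, so any stored value is cleared.
MODEL_BODY='{
  "model": {"id": "claude-opus-5-5", "effort": "high"}
}'

# Full replacement: every MCP server must be referenced by an mcp_toolset,
# so mcp_servers and tools are sent together here.
# Assumption: the request field is named mcp_server_name, as in responses.
MCP_BODY='{
  "mcp_servers": [
    {
      "type": "url",
      "name": "example-mcp",
      "url": "https://example-server.modelcontextprotocol.io/sse"
    }
  ],
  "tools": [
    {"type": "agent_toolset_20260401"},
    {"type": "mcp_toolset", "mcp_server_name": "example-mcp"}
  ]
}'

# Merge: if the stored multiagent is also multiagent_20261001, only
# workflows changes; advisor and subagents keep their stored values.
MULTIAGENT_BODY='{
  "multiagent": {
    "type": "multiagent_20261001",
    "workflows": {"type": "disabled"}
  }
}'
```

Each value is intended as the JSON body of a separate `POST /v1/agents/{agent_id}` request.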

- `description: optional string or null`

  Description. Omit to preserve; send empty string or null to clear.

  maxLength: 2048

- `execution_identity: optional BetaManagedAgentsExecutionIdentityParams or null`

  Execution principal for runs of this agent. Full replacement. Omit to preserve; send null or `{"type": "service_account"}` to restore the default.

  - `BetaManagedAgentsAWSRoleExecutionIdentityParams object`

    An AWS IAM role principal.

    - `type: "aws_role"`

    - `role_arn: string`

      The IAM role's ARN, e.g. "arn:aws:iam::123456789012:role/my-agent-runner". Maximum 2048 characters.

      maxLength: 2048, pattern: ^arn:aws(-[a-z]+)*:iam::[0-9]{12}:role/[\w+=,.@/-]+$

  - `BetaManagedAgentsServiceAccountExecutionIdentityParams object`

    The Anthropic-managed service account, which is the default execution principal. Carries no identifier.

    - `type: "service_account"`

- `mcp_servers: optional array of BetaManagedAgentsURLMCPServerParams or null`

  MCP servers. Full replacement. Omit to preserve; send empty array or `null` to clear. Names must be unique. Maximum 20. Every server must be referenced by an `mcp_toolset` in the agent's resulting `tools`; unreferenced servers are rejected. See the [MCP connector guide](https://platform.claude.com/docs/en/managed-agents/mcp-connector?sdk=http).

  - `type: "url"`

  - `name: string`

    Unique name for this server, referenced by mcp_toolset configurations. 1-255 characters.

    minLength: 1, maxLength: 255

  - `url: string`

    Endpoint URL for the MCP server.

    maxLength: 2048

- `metadata: optional map[string] or null`

  Metadata patch. Set a key to a string to upsert it, or to null to delete it. Omit the field to preserve. The stored metadata is limited to 16 keys (up to 64 characters each) with values up to 512 characters.

- `model: optional BetaManagedAgentsModel or BetaManagedAgentsModelConfigParams`

  Model identifier. Accepts the [model string](https://platform.claude.com/docs/en/about-claude/models/overview?sdk=http#latest-models-comparison), e.g. `claude-opus-5-5`, or a `model_config` object for additional configuration control. Omit to preserve. Cannot be cleared.

  - `BetaManagedAgentsModel = "claude-opus-5-6" or "claude-sonnet-5-6" or "claude-fable-5-2" or 15 more or string`

    The model that will power your agent.

    See [models](https://docs.anthropic.com/en/docs/models-overview) for additional details and options.

    - `"claude-opus-5-6"`

      Powerful intelligence for coding, knowledge work, and long-running agents

    - `"claude-sonnet-5-6"`

      Efficient model for coding and agents

    - `"claude-fable-5-2"`

      Built for the most ambitious work in coding, enterprise workflows, and the sciences

    - `"claude-haiku-5-5"`

      Fastest model for high-volume, real-time tasks

    - `"claude-sonnet-5-5"`

      Efficient model for coding and agents

    - `"claude-opus-5-5"`

      Powerful intelligence for coding, knowledge work, and long-running agents

    - `"claude-fable-5-1"`

      Frontier intelligence for ambitious tasks across coding, scientific discovery, and enterprise workflows

    - `"claude-sonnet-5"`

      Efficient model for coding and agents

    - `"claude-fable-5"`

      Next generation of intelligence for the hardest knowledge work and coding problems

    - `"claude-opus-5"`

      Powerful intelligence for long-running agents and coding

    - `"claude-opus-4-8"`

      Powerful intelligence for long-running agents and coding

    - `"claude-opus-4-7"`

      Powerful intelligence for long-running agents and coding

    - `"claude-opus-4-6"`

      Powerful intelligence for long-running agents and coding

    - `"claude-sonnet-4-6"`

      Best combination of speed and intelligence

    - `"claude-haiku-4-5"`

    - `"claude-haiku-4-5-20251001"`

    - `"claude-opus-4-5"`

      **Deprecated**: Will reach end-of-life on January 22, 2027. Please migrate to claude-opus-5-5. Visit https://docs.anthropic.com/en/docs/resources/model-deprecations for more information.

      Powerful intelligence for long-running agents and coding

    - `"claude-opus-4-5-20251101"`

      **Deprecated**: Will reach end-of-life on January 22, 2027. Please migrate to claude-opus-5-5. Visit https://docs.anthropic.com/en/docs/resources/model-deprecations for more information.

      Powerful intelligence for long-running agents and coding

    - `string`

  - `BetaManagedAgentsModelConfigParams object`

    An object that provides additional control over how the model is used.

    - `id: BetaManagedAgentsModel`

      The model that will power your agent.

      See [models](https://docs.anthropic.com/en/docs/models-overview) for additional details and options.

    - `effort: optional "low" or "medium" or "high" or 2 more or BetaManagedAgentsEffortLow or BetaManagedAgentsEffortMedium or 3 more or null`

      How hard Claude works on each inference call. Accepts a bare level string (`"high"`) or `{"type": "high"}`. On create, omitting it resolves the per-model default; on update, omitting it leaves the stored value unchanged.

      - `"low"`

        Low effort. Favors latency over reasoning depth.

      - `"medium"`

        Medium effort. Balances latency and reasoning depth.

      - `"high"`

        High effort. Favors reasoning depth.

      - `"xhigh"`

        Extra-high effort. Not all models accept this level.

      - `"max"`

        Maximum effort. Favors reasoning depth over latency.

      - `BetaManagedAgentsEffortLow object`

        Low effort. Favors latency over reasoning depth.

        - `type: "low"`

      - `BetaManagedAgentsEffortMedium object`

        Medium effort. Balances latency and reasoning depth.

        - `type: "medium"`

      - `BetaManagedAgentsEffortHigh object`

        High effort. Favors reasoning depth.

        - `type: "high"`

      - `BetaManagedAgentsEffortXHigh object`

        Extra-high effort. Not all models accept this level.

        - `type: "xhigh"`

      - `BetaManagedAgentsEffortMax object`

        Maximum effort. Favors reasoning depth over latency.

        - `type: "max"`

    - `inference_geo: optional string or null`

      Geographic region for model inference. When unset, requests fall back to the workspace's `default_inference_geo`. On update, `model` is replaced as a whole object, so omitting `inference_geo` clears it.

    - `speed: optional "standard" or "fast" or null`

      Inference speed mode. `fast` provides significantly faster output token generation at premium pricing. Defaults to `standard`. Not all models support `fast`; invalid combinations are rejected at create time.

      - `"standard"`

      - `"fast"`

- `multiagent: optional BetaManagedAgentsMultiagentParams or null`

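  Multiagent orchestration configuration. Full replacement, except that a `multiagent_20261001` configuration is merged into a stored configuration of the same type. Omit to preserve; send null to clear.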

  - `BetaManagedAgentsMultiagentCoordinatorParams object`

    A coordinator topology: the session's primary thread orchestrates work by spawning session threads, each running an agent drawn from the `agents` roster. Recommendation: use `multiagent_20261001` instead of `coordinator`.

    - `type: "coordinator"`

    - `agents: array of BetaManagedAgentsMultiagentRosterEntryParams`

      Agents the coordinator may spawn as session threads. 1–20 entries. Each entry is an agent ID string, a versioned `{"type":"agent","id","version"}` reference, `{"type":"self"}` to allow recursive self-invocation, or an `advisor` entry. Entries must reference distinct agents (after resolving `self` and string forms); at most one `self`. Referenced agents must exist, must not be archived, and must not themselves have `multiagent` set (depth limit 1).

      - `string`

      - `BetaManagedAgentsAgentParams object`

        Specification for an Agent. Provide a specific `version`, or use the short form `agent="agent_id"` for the most recent version.

        - `type: "agent"`

        - `id: string`

          The `agent` ID.

          minLength: 1, maxLength: 128

        - `version: optional number`

          The specific `agent` version to use. Omit to use the latest version. Must be at least 1 if specified.

          format: int32

      - `BetaManagedAgentsMultiagentSelfParams object`

        Sentinel roster entry meaning "the agent that owns this configuration". Resolved server-side to a concrete agent reference.

        - `type: "self"`

      - `BetaManagedAgentsAdvisorParams object`

        Platform advisor roster entry: a model the session's primary thread may consult mid-turn. At most one per roster; the entry occupies the roster name `anthropic.advisor`.

        - `type: "advisor"`

        - `model: string`

          A Claude model ID. The model must be permitted as an advisor for this agent's model.

          minLength: 1, maxLength: 256

  - `BetaManagedAgentsMultiagent20261001Params object`

    Multiagent configuration with three members (`advisor`, `subagents`, and `workflows`), each enabled or disabled independently.

    On an update, if the agent's stored `multiagent` also has type `multiagent_20261001`, this configuration is merged into the stored one, level by level, instead of replacing it. A key that the update omits keeps its stored value. A key sent as null takes its default (this also applies on create), so `"workflows": null` enables workflows. An object sent with a `type` other than the stored one replaces the stored object, and the keys it omits take their defaults. A `predefined_agents` list that is sent replaces the stored list.

    Every object that is sent needs its `type`, and an enabled `advisor` needs its `model`. Other validation applies to the merged result.

    - `type: "multiagent_20261001"`

    - `advisor: optional BetaManagedAgentsMultiagentAdvisorParams or null`

      Whether the session's primary thread can consult an advisor model. Defaults to disabled.

      - `BetaManagedAgentsMultiagentAdvisorEnabledParams object`

        The session's primary thread can consult `model` mid-turn.

        - `type: "enabled"`

        - `model: string`

          A Claude model ID. The model must be permitted as an advisor for this agent's model.

          minLength: 1, maxLength: 256

      - `BetaManagedAgentsMultiagentAdvisorDisabledParams object`

        The agent has no advisor.

        - `type: "disabled"`

    - `subagents: optional BetaManagedAgentsMultiagentSubagentsParams or null`

      Whether the agent can spawn session threads. Defaults to enabled.

      - `BetaManagedAgentsMultiagentSubagentsEnabledParams object`

        The agent can spawn session threads. Each thread runs a predefined agent, which is a saved agent in `predefined_agents`, or an inline agent, which the agent defines when it spawns the thread and which is not saved. If `inline_agents` is disabled, `predefined_agents` must name at least one agent.

        - `type: "enabled"`

        - `inline_agents: optional BetaManagedAgentsMultiagentInlineAgentsParams or null`

          Whether the agent can define inline agents when it spawns session threads. Defaults to enabled.

          - `BetaManagedAgentsMultiagentInlineAgentsEnabledParams object`

            The agent can define inline agents.

            - `type: "enabled"`

          - `BetaManagedAgentsMultiagentInlineAgentsDisabledParams object`

            The agent cannot define inline agents.

            - `type: "disabled"`

        - `predefined_agents: optional array of BetaManagedAgentsMultiagentPredefinedAgentParams or null`

          Predefined agents that this agent can spawn as session threads. At most 20. Defaults to null. Null and an empty list both mean no predefined agents. This list is separate from `workflows.predefined_agents`, and an agent in one list is not added to the other.

          - `string`

          - `BetaManagedAgentsAgentParams object`

            Specification for an Agent. Provide a specific `version`, or use the short form `agent="agent_id"` for the most recent version.

          - `BetaManagedAgentsMultiagentSelfParams object`

            Sentinel roster entry meaning "the agent that owns this configuration". Resolved server-side to a concrete agent reference.

      - `BetaManagedAgentsMultiagentSubagentsDisabledParams object`

        The agent cannot spawn session threads.

        - `type: "disabled"`

    - `workflows: optional BetaManagedAgentsMultiagentWorkflowsParams or null`

      Whether the agent can start workflow runs. Defaults to enabled.

      - `BetaManagedAgentsMultiagentWorkflowsEnabledParams object`

        The agent can start workflow runs. Each run follows a plan, a program that the agent writes. A plan can use predefined agents, which are the saved agents in `predefined_agents`, and inline agents, which it defines itself and which are not saved. If `inline_agents` is disabled, `predefined_agents` must name at least one agent.

        - `type: "enabled"`

        - `inline_agents: optional BetaManagedAgentsMultiagentInlineAgentsParams or null`

          Whether a run's plan can define inline agents. Defaults to enabled.

        - `predefined_agents: optional array of BetaManagedAgentsMultiagentPredefinedAgentParams or null`

          Predefined agents that a run's plan can use. At most 20. Defaults to null. Null and an empty list both mean no predefined agents. This list is separate from `subagents.predefined_agents`, and an agent in one list is not added to the other.

          - `string`

          - `BetaManagedAgentsAgentParams object`

            Specification for an Agent. Provide a specific `version`, or use the short form `agent="agent_id"` for the most recent version.

          - `BetaManagedAgentsMultiagentSelfParams object`

            Sentinel roster entry meaning "the agent that owns this configuration". Resolved server-side to a concrete agent reference.

      - `BetaManagedAgentsMultiagentWorkflowsDisabledParams object`

        The agent cannot start workflow runs.

        - `type: "disabled"`

- `name: optional string`

  Human-readable name. Must be non-empty. Omit to preserve. Cannot be cleared.

  maxLength: 256

- `skills: optional array of BetaManagedAgentsSkillParams or null`

  Skills. Full replacement. Omit to preserve; send empty array or null to clear.

  - `BetaManagedAgentsAnthropicSkillParams object`

    An Anthropic-managed skill.

    - `type: "anthropic"`

    - `skill_id: string`

      Identifier of the Anthropic skill (e.g., "xlsx").

      minLength: 1, maxLength: 64

    - `version: optional string or null`

      Version to pin. Defaults to latest if omitted.

      minLength: 1, maxLength: 64

  - `BetaManagedAgentsCustomSkillParams object`

    A user-created custom skill.

    - `type: "custom"`

    - `skill_id: string`

      Tagged ID of the custom skill (e.g., "skill_01XJ5...").

      minLength: 1, maxLength: 64

    - `version: optional string or null`

      Version to pin. Defaults to latest if omitted.

      minLength: 1, maxLength: 64

- `system: optional string or null`

  System prompt. Up to 400,000 bytes of UTF-8 text. Omit to preserve; send empty string or null to clear.

- `tools: optional array of BetaManagedAgentsAgentToolset20260401Params or BetaManagedAgentsMCPToolsetParams or BetaManagedAgentsCustomToolParams or null`

  Tool configurations available to the agent. Full replacement. Omit to preserve; send empty array or null to clear. Maximum 256 tools across all toolsets.

  - `BetaManagedAgentsAgentToolset20260401Params object`

    Configuration for built-in agent tools. Use this to enable or disable groups of tools available to the agent.

    - `type: "agent_toolset_20260401"`

    - `configs: optional array of BetaManagedAgentsAgentToolConfigParams`

      Per-tool configuration overrides.

      - `BetaManagedAgentsBashToolConfigParams object`

        Configuration override for the bash tool.

        - `type: optional "bash"`

        - `name: "bash"`

          Must be "bash".

        - `enabled: optional boolean or null`

          Whether this tool is enabled and available to Claude. Overrides the `default_config` setting.

        - `permission_policy: optional BetaManagedAgentsAlwaysAllowPolicy or BetaManagedAgentsAlwaysAskPolicy or BetaManagedAgentsAutoPolicy or null`

          Permission policy for this tool. Controls whether tool calls are auto-approved or require confirmation.

          - `BetaManagedAgentsAlwaysAllowPolicy object`

            Tool calls are automatically approved without user confirmation.

            - `type: "always_allow"`

          - `BetaManagedAgentsAlwaysAskPolicy object`

            Tool calls require user confirmation before execution.

            - `type: "always_ask"`

          - `BetaManagedAgentsAutoPolicy object`

            The server decides each tool call individually. It uses the tool, its input, and the session content so far to judge whether the call is safe to execute or high-risk: a safe call evaluates to allow, and a high-risk call evaluates to deny. If the server cannot reach a judgment, the call evaluates to ask or, for some causes, to deny (for example, when the organization is out of credits or has reached a spend limit).

            - `type: "auto"`

      - `BetaManagedAgentsEditToolConfigParams object`

        Configuration override for the edit tool.

        - `type: optional "edit"`

        - `name: "edit"`

          Must be "edit".

        - `enabled: optional boolean or null`

          Whether this tool is enabled and available to Claude. Overrides the `default_config` setting.

        - `permission_policy: optional BetaManagedAgentsAlwaysAllowPolicy or BetaManagedAgentsAlwaysAskPolicy or BetaManagedAgentsAutoPolicy or null`

          Permission policy for this tool. Controls whether tool calls are auto-approved or require confirmation.

          - `BetaManagedAgentsAlwaysAllowPolicy object`

            Tool calls are automatically approved without user confirmation.

          - `BetaManagedAgentsAlwaysAskPolicy object`

            Tool calls require user confirmation before execution.

          - `BetaManagedAgentsAutoPolicy object`

            The server decides each tool call individually. It uses the tool, its input, and the session content so far to judge whether the call is safe to execute or high-risk: a safe call evaluates to allow, and a high-risk call evaluates to deny. If the server cannot reach a judgment, the call evaluates to ask or, for some causes, to deny (for example, when the organization is out of credits or has reached a spend limit).

      - `BetaManagedAgentsReadToolConfigParams object`

        Configuration override for the read tool.

        - `type: optional "read"`

        - `name: "read"`

          Must be "read".

        - `enabled: optional boolean or null`

          Whether this tool is enabled and available to Claude. Overrides the `default_config` setting.

        - `permission_policy: optional BetaManagedAgentsAlwaysAllowPolicy or BetaManagedAgentsAlwaysAskPolicy or BetaManagedAgentsAutoPolicy or null`

          Permission policy for this tool. Controls whether tool calls are auto-approved or require confirmation.

          - `BetaManagedAgentsAlwaysAllowPolicy object`

            Tool calls are automatically approved without user confirmation.

          - `BetaManagedAgentsAlwaysAskPolicy object`

            Tool calls require user confirmation before execution.

          - `BetaManagedAgentsAutoPolicy object`

            The server decides each tool call individually. It uses the tool, its input, and the session content so far to judge whether the call is safe to execute or high-risk: a safe call evaluates to allow, and a high-risk call evaluates to deny. If the server cannot reach a judgment, the call evaluates to ask or, for some causes, to deny (for example, when the organization is out of credits or has reached a spend limit).

      - `BetaManagedAgentsWriteToolConfigParams object`

        Configuration override for the write tool.

        - `type: optional "write"`

        - `name: "write"`

          Must be "write".

        - `enabled: optional boolean or null`

          Whether this tool is enabled and available to Claude. Overrides the `default_config` setting.

        - `permission_policy: optional BetaManagedAgentsAlwaysAllowPolicy or BetaManagedAgentsAlwaysAskPolicy or BetaManagedAgentsAutoPolicy or null`

          Permission policy for this tool. Controls whether tool calls are auto-approved or require confirmation.

          - `BetaManagedAgentsAlwaysAllowPolicy object`

            Tool calls are automatically approved without user confirmation.

          - `BetaManagedAgentsAlwaysAskPolicy object`

            Tool calls require user confirmation before execution.

          - `BetaManagedAgentsAutoPolicy object`

            The server decides each tool call individually. It uses the tool, its input, and the session content so far to judge whether the call is safe to execute or high-risk: a safe call evaluates to allow, and a high-risk call evaluates to deny. If the server cannot reach a judgment, the call evaluates to ask or, for some causes, to deny (for example, when the organization is out of credits or has reached a spend limit).

      - `BetaManagedAgentsGlobToolConfigParams object`

        Configuration override for the glob tool.

        - `type: optional "glob"`

        - `name: "glob"`

          Must be "glob".

        - `enabled: optional boolean or null`

          Whether this tool is enabled and available to Claude. Overrides the `default_config` setting.

        - `permission_policy: optional BetaManagedAgentsAlwaysAllowPolicy or BetaManagedAgentsAlwaysAskPolicy or BetaManagedAgentsAutoPolicy or null`

          Permission policy for this tool. Controls whether tool calls are auto-approved or require confirmation.

          - `BetaManagedAgentsAlwaysAllowPolicy object`

            Tool calls are automatically approved without user confirmation.

          - `BetaManagedAgentsAlwaysAskPolicy object`

            Tool calls require user confirmation before execution.

          - `BetaManagedAgentsAutoPolicy object`

            The server decides each tool call individually. It uses the tool, its input, and the session content so far to judge whether the call is safe to execute or high-risk: a safe call evaluates to allow, and a high-risk call evaluates to deny. If the server cannot reach a judgment, the call evaluates to ask or, for some causes, to deny (for example, when the organization is out of credits or has reached a spend limit).

      - `BetaManagedAgentsGrepToolConfigParams object`

        Configuration override for the grep tool.

        - `type: optional "grep"`

        - `name: "grep"`

          Must be "grep".

        - `enabled: optional boolean or null`

          Whether this tool is enabled and available to Claude. Overrides the `default_config` setting.

        - `permission_policy: optional BetaManagedAgentsAlwaysAllowPolicy or BetaManagedAgentsAlwaysAskPolicy or BetaManagedAgentsAutoPolicy or null`

          Permission policy for this tool. Controls whether tool calls are auto-approved or require confirmation.

          - `BetaManagedAgentsAlwaysAllowPolicy object`

            Tool calls are automatically approved without user confirmation.

          - `BetaManagedAgentsAlwaysAskPolicy object`

            Tool calls require user confirmation before execution.

          - `BetaManagedAgentsAutoPolicy object`

            The server decides each tool call individually. It uses the tool, its input, and the session content so far to judge whether the call is safe to execute or high-risk: a safe call evaluates to allow, and a high-risk call evaluates to deny. If the server cannot reach a judgment, the call evaluates to ask or, for some causes, to deny (for example, when the organization is out of credits or has reached a spend limit).

      - `BetaManagedAgentsWebFetchToolConfigParams object`

        Configuration override for the web_fetch tool.

        - `type: optional "web_fetch"`

        - `name: "web_fetch"`

          Must be "web_fetch".

        - `allowed_domains: optional array of string`

          Only fetch URLs whose host is one of these domains or a subdomain of one. Each entry is a plain hostname like "docs.example.com" (no scheme, port, or path). At most 64 entries; an empty list is rejected (omit the field instead). Cannot be combined with `blocked_domains`.

        - `blocked_domains: optional array of string`

          Never fetch URLs whose host is one of these domains or a subdomain of one. Each entry is a plain hostname like "ads.example.com" (no scheme, port, or path). At most 64 entries; an empty list is rejected (omit the field instead). Cannot be combined with `allowed_domains`.

        - `enabled: optional boolean or null`

          Whether this tool is enabled and available to Claude. Overrides the `default_config` setting.

        - `max_content_tokens: optional number or null`

          Maximum number of tokens of fetched text content to include in context per call. Does not apply to binary content such as PDFs.

          format: int32

        - `permission_policy: optional BetaManagedAgentsAlwaysAllowPolicy or BetaManagedAgentsAlwaysAskPolicy or BetaManagedAgentsAutoPolicy or null`

          Permission policy for this tool. Controls whether tool calls are auto-approved or require confirmation.

          - `BetaManagedAgentsAlwaysAllowPolicy object`

            Tool calls are automatically approved without user confirmation.

          - `BetaManagedAgentsAlwaysAskPolicy object`

            Tool calls require user confirmation before execution.

          - `BetaManagedAgentsAutoPolicy object`

            The server decides each tool call individually. It uses the tool, its input, and the session content so far to judge whether the call is safe to execute or high-risk: a safe call evaluates to allow, and a high-risk call evaluates to deny. If the server cannot reach a judgment, the call evaluates to ask or, for some causes, to deny (for example, when the organization is out of credits or has reached a spend limit).

        - `url_sources: optional BetaManagedAgentsWebFetchURLSourcesParams or null`

          Which sources contribute URLs the tool may fetch. Omit to allow every source.

          - `client_tool_results: optional BetaManagedAgentsWebFetchURLSourceToolFilterParams or null`

            Which custom tools' results contribute URLs that may be fetched: "all" (the default), "none", or an `only` or `except` list. Each name in a list must be a custom tool in the same `tools` array.

            - `BetaManagedAgentsWebFetchURLSourceShorthand = "all" or "none"`

              String form of a `url_sources` value that has no field other than its type: "all" means `{"type": "all"}` and "none" means `{"type": "none"}`.

              - `"all"`

              - `"none"`

            - `BetaManagedAgentsWebFetchURLSourceToolFilter = BetaManagedAgentsWebFetchURLSourceAll or BetaManagedAgentsWebFetchURLSourceNone or BetaManagedAgentsWebFetchURLSourceOnly or BetaManagedAgentsWebFetchURLSourceExcept`

              Which tools' results contribute URLs that may be fetched.

              - `BetaManagedAgentsWebFetchURLSourceAll object`

                Every URL from this source may be fetched. This is the default.

                - `type: "all"`

              - `BetaManagedAgentsWebFetchURLSourceNone object`

                This source contributes no URLs that may be fetched.

                - `type: "none"`

              - `BetaManagedAgentsWebFetchURLSourceOnly object`

                Only the named tools' results contribute URLs that may be fetched.

                - `type: "only"`

                - `tools: array of BetaManagedAgentsWebFetchURLSourceToolReference`

                  The tools whose results contribute. Between 1 and 128 entries, each with a unique name. An empty list is rejected; use "none" to exclude every tool's results.

                  - `type: "tool_reference"`

                    Must be "tool_reference".

                  - `name: string`

                    Name of the tool. Matched exactly; the comparison is case-sensitive.

                    minLength: 1, maxLength: 128

              - `BetaManagedAgentsWebFetchURLSourceExcept object`

                Every tool's results contribute URLs that may be fetched, except the named tools' results.

                - `type: "except"`

                - `tools: array of BetaManagedAgentsWebFetchURLSourceToolReference`

                  The tools whose results do not contribute. Between 1 and 128 entries, each with a unique name. An empty list is rejected; use "all" to include every tool's results.

                  - `type: "tool_reference"`

                    Must be "tool_reference".

                  - `name: string`

                    Name of the tool. Matched exactly; the comparison is case-sensitive.

                    minLength: 1, maxLength: 128

          - `server_tool_results: optional BetaManagedAgentsWebFetchURLSourceToolFilterParams or null`

            Which of the `web_search` and `web_fetch` tools' results contribute URLs that may be fetched: "all" (the default), "none", or an `only` or `except` list. Each name in a list must be "web_search" or "web_fetch".

          - `user_input: optional BetaManagedAgentsWebFetchURLSourceUserInputParams or null`

            Whether URLs in the text of user messages may be fetched: "all" (the default) or "none".

            - `BetaManagedAgentsWebFetchURLSourceShorthand = "all" or "none"`

              String form of a `url_sources` value that has no field other than its type: "all" means `{"type": "all"}` and "none" means `{"type": "none"}`.

            - `BetaManagedAgentsWebFetchURLSourceUserInput = BetaManagedAgentsWebFetchURLSourceAll or BetaManagedAgentsWebFetchURLSourceNone`

              Whether URLs in the text of user messages may be fetched.

              - `BetaManagedAgentsWebFetchURLSourceAll object`

                Every URL from this source may be fetched. This is the default.

              - `BetaManagedAgentsWebFetchURLSourceNone object`

                This source contributes no URLs that may be fetched.

      - `BetaManagedAgentsWebSearchToolConfigParams object`

        Configuration override for the web_search tool.

        - `type: optional "web_search"`

        - `name: "web_search"`

          Must be "web_search".

        - `allowed_domains: optional array of string`

          Only return search results whose host is one of these domains or a subdomain of one. Each entry is a plain hostname like "docs.example.com" (no scheme or port; an optional path suffix is accepted). At most 64 entries; an empty list is rejected (omit the field instead). Cannot be combined with `blocked_domains`.

        - `blocked_domains: optional array of string`

          Never return search results whose host is one of these domains or a subdomain of one. Each entry is a plain hostname like "ads.example.com" (no scheme or port; an optional path suffix is accepted). At most 64 entries; an empty list is rejected (omit the field instead). Cannot be combined with `allowed_domains`.

        - `enabled: optional boolean or null`

          Whether this tool is enabled and available to Claude. Overrides the `default_config` setting.

        - `permission_policy: optional BetaManagedAgentsAlwaysAllowPolicy or BetaManagedAgentsAlwaysAskPolicy or BetaManagedAgentsAutoPolicy or null`

          Permission policy for this tool. Controls whether tool calls are auto-approved or require confirmation.

          - `BetaManagedAgentsAlwaysAllowPolicy object`

            Tool calls are automatically approved without user confirmation.

          - `BetaManagedAgentsAlwaysAskPolicy object`

            Tool calls require user confirmation before execution.

          - `BetaManagedAgentsAutoPolicy object`

            The server decides each tool call individually. It uses the tool, its input, and the session content so far to judge whether the call is safe to execute or high-risk: a safe call evaluates to allow, and a high-risk call evaluates to deny. If the server cannot reach a judgment, the call evaluates to ask or, for some causes, to deny (for example, when the organization is out of credits or has reached a spend limit).

        - `user_location: optional BetaManagedAgentsUserLocation or null`

          Approximate user location for search result localization.

          - `type: "approximate"`

            Location precision. Only "approximate" is supported.

          - `city: optional string or null`

            City name.

            minLength: 1, maxLength: 255

          - `country: optional string or null`

            Two-letter (alpha-2) ISO 3166-1 country code, uppercase.

            pattern: ^[A-Z]{2}$

          - `region: optional string or null`

            Region or state name.

            minLength: 1, maxLength: 255

          - `timezone: optional string or null`

            IANA timezone identifier (e.g., "America/Los_Angeles").

            minLength: 1, maxLength: 255

    - `default_config: optional BetaManagedAgentsAgentToolsetDefaultConfigParams or null`

      Default configuration applied to all tools in this set.

      - `enabled: optional boolean or null`

        Whether tools are enabled and available to Claude by default. Defaults to true if not specified.

      - `permission_policy: optional BetaManagedAgentsAlwaysAllowPolicy or BetaManagedAgentsAlwaysAskPolicy or BetaManagedAgentsAutoPolicy or null`

        Default permission policy for tools. Controls whether tool calls are auto-approved or require confirmation.

        - `BetaManagedAgentsAlwaysAllowPolicy object`

          Tool calls are automatically approved without user confirmation.

        - `BetaManagedAgentsAlwaysAskPolicy object`

          Tool calls require user confirmation before execution.

        - `BetaManagedAgentsAutoPolicy object`

          The server decides each tool call individually. It uses the tool, its input, and the session content so far to judge whether the call is safe to execute or high-risk: a safe call evaluates to allow, and a high-risk call evaluates to deny. If the server cannot reach a judgment, the call evaluates to ask or, for some causes, to deny (for example, when the organization is out of credits or has reached a spend limit).

  - `BetaManagedAgentsMCPToolsetParams object`

    Configuration for tools from an MCP server defined in `mcp_servers`.

    - `type: "mcp_toolset"`

    - `mcp_server_name: string`

      Name of the MCP server. Must match a server name from the `mcp_servers` array. 1-255 characters.

      minLength: 1, maxLength: 255

    - `configs: optional array of BetaManagedAgentsMCPToolConfigParams`

      Per-tool configuration overrides.

      - `name: string`

        Name of the MCP tool to configure. 1-128 characters.

        minLength: 1, maxLength: 128

      - `enabled: optional boolean or null`

        Whether this tool is enabled. Overrides the `default_config` setting.

      - `permission_policy: optional BetaManagedAgentsAlwaysAllowPolicy or BetaManagedAgentsAlwaysAskPolicy or BetaManagedAgentsAutoPolicy or null`

        Permission policy for this tool. Overrides the `default_config` setting.

        - `BetaManagedAgentsAlwaysAllowPolicy object`

          Tool calls are automatically approved without user confirmation.

        - `BetaManagedAgentsAlwaysAskPolicy object`

          Tool calls require user confirmation before execution.

        - `BetaManagedAgentsAutoPolicy object`

          The server decides each tool call individually. It uses the tool, its input, and the session content so far to judge whether the call is safe to execute or high-risk: a safe call evaluates to allow, and a high-risk call evaluates to deny. If the server cannot reach a judgment, the call evaluates to ask or, for some causes, to deny (for example, when the organization is out of credits or has reached a spend limit).

    - `default_config: optional BetaManagedAgentsMCPToolsetDefaultConfigParams or null`

      Default configuration for all tools from this server.

      - `enabled: optional boolean or null`

        Whether tools are enabled by default. Defaults to true if not specified.

      - `permission_policy: optional BetaManagedAgentsAlwaysAllowPolicy or BetaManagedAgentsAlwaysAskPolicy or BetaManagedAgentsAutoPolicy or null`

        Default permission policy for tools from this server.

        - `BetaManagedAgentsAlwaysAllowPolicy object`

          Tool calls are automatically approved without user confirmation.

        - `BetaManagedAgentsAlwaysAskPolicy object`

          Tool calls require user confirmation before execution.

        - `BetaManagedAgentsAutoPolicy object`

          The server decides each tool call individually. It uses the tool, its input, and the session content so far to judge whether the call is safe to execute or high-risk: a safe call evaluates to allow, and a high-risk call evaluates to deny. If the server cannot reach a judgment, the call evaluates to ask or, for some causes, to deny (for example, when the organization is out of credits or has reached a spend limit).

  - `BetaManagedAgentsCustomToolParams object`

    A custom tool that is run by the API client rather than by the agent. Calls reach the client as `agent.custom_tool_use` events, and each event says what the client does next. The tool's `permission_policy` sets how the server decides each call: it allows the call (`always_allow`), asks for a `user.tool_confirmation` first (`always_ask`), or judges each call individually and allows it, asks for confirmation, or denies it (`auto`).

    - `type: "custom"`

    - `description: string`

      Description of what the tool does, shown to the agent to help it decide when to use the tool.

      minLength: 1

    - `input_schema: BetaManagedAgentsCustomToolInputSchema`

      JSON Schema defining the expected input parameters for the tool.

      - `type: "object"`

      - `properties: optional map[unknown] or null`

      - `required: optional array of string or null`

    - `name: string`

      Unique name for the tool. 1-128 characters; letters, digits, underscores, and hyphens.

      minLength: 1, maxLength: 128, pattern: ^[a-zA-Z0-9_-]{1,128}$

    - `permission_policy: optional BetaManagedAgentsAlwaysAllowPolicy or BetaManagedAgentsAlwaysAskPolicy or BetaManagedAgentsAutoPolicy or null`

      Permission policy for this tool, evaluated by the server for each call. Defaults to `always_allow`. The decision is in `evaluated_permission` on the call's `agent.custom_tool_use` event.

      On allow, the client runs the tool and sends `user.custom_tool_result`.

      On ask, the client first answers with `user.tool_confirmation` naming the event ID. If it allowed the call, it then runs the tool and sends `user.custom_tool_result` for the same ID.

      On deny, the client does not run the tool: the server itself closes the call with an error result, any result the client sends for that ID has no effect, and the agent continues.

      - `BetaManagedAgentsAlwaysAllowPolicy object`

        Tool calls are automatically approved without user confirmation.

      - `BetaManagedAgentsAlwaysAskPolicy object`

        Tool calls require user confirmation before execution.

      - `BetaManagedAgentsAutoPolicy object`

        The server decides each tool call individually. It uses the tool, its input, and the session content so far to judge whether the call is safe to execute or high-risk: a safe call evaluates to allow, and a high-risk call evaluates to deny. If the server cannot reach a judgment, the call evaluates to ask or, for some causes, to deny (for example, when the organization is out of credits or has reached a spend limit).

- `version: optional number`

  The agent's current version, used to prevent concurrent overwrites. Obtain this value from a create or retrieve response. Must be at least 1 if specified. When supplied, the request fails if it does not match the server's current version; omit to apply the update unconditionally.

  format: int32
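
Several body parameters distinguish between omitting a field (preserve) and sending `null` (clear). A minimal sketch of one way to build the request body with that distinction; `OMIT` and `build_update_body` are hypothetical names, not part of the API, and the version number is a placeholder.

```python
import json

# Hypothetical sentinel that distinguishes "omit the field" from "send null".
OMIT = object()


def build_update_body(name=OMIT, system=OMIT, skills=OMIT, tools=OMIT, version=OMIT):
    """Hypothetical helper: keep only the fields the caller set explicitly."""
    if name is not OMIT and not name:
        raise ValueError("name must be non-empty and cannot be cleared")
    fields = {
        "name": name,
        "system": system,
        "skills": skills,
        "tools": tools,
        "version": version,
    }
    return {key: value for key, value in fields.items() if value is not OMIT}


body = build_update_body(
    system=None,  # serialized as null, which clears the system prompt
    skills=[{"type": "anthropic", "skill_id": "xlsx"}],  # replaces the whole list
    version=3,  # placeholder; take this from a create or retrieve response
)
print(json.dumps(body, indent=2))
```

Because `name` and `tools` are absent from the body, the update leaves them unchanged.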
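
For the built-in toolset, entries in `configs` override `default_config`. The sketch below shows a toolset that disables everything by default and turns on two tools, plus a hypothetical `effective_config` helper that approximates the lookup.

```python
toolset = {
    "type": "agent_toolset_20260401",
    "default_config": {
        "enabled": False,
        "permission_policy": {"type": "always_ask"},
    },
    "configs": [
        {"name": "read", "enabled": True, "permission_policy": {"type": "always_allow"}},
        {"name": "bash", "enabled": True},  # no policy set, so the default applies
    ],
}


def effective_config(toolset, tool_name):
    """Hypothetical helper: return (enabled, permission_policy) for one tool."""
    default = toolset.get("default_config", {})
    configs = toolset.get("configs", [])
    override = next((c for c in configs if c["name"] == tool_name), {})

    def pick(key, fallback):
        for source in (override, default):
            if key in source:
                return source[key]
        return fallback

    # Tools default to enabled; None means no policy was configured in the request.
    return pick("enabled", True), pick("permission_policy", None)


for tool in ("read", "bash", "write"):
    print(tool, effective_config(toolset, tool))
```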
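
The `allowed_domains` and `blocked_domains` fields of `web_fetch` match a host that equals a listed domain or is a subdomain of one. A minimal sketch of that rule; `host_matches` and `may_fetch` are hypothetical helpers, and the server's exact matching may differ.

```python
from urllib.parse import urlsplit


def host_matches(url, domains):
    """Hypothetical helper: True if the URL's host is a domain or a subdomain of one."""
    host = urlsplit(url).hostname or ""  # hostname is lowercased and has no port
    return any(host == d or host.endswith("." + d) for d in domains)


def may_fetch(config, url):
    """Hypothetical helper: apply only the domain rules of a web_fetch config."""
    allowed = config.get("allowed_domains")
    blocked = config.get("blocked_domains")
    if allowed is not None and blocked is not None:
        raise ValueError("allowed_domains cannot be combined with blocked_domains")
    if allowed is not None:
        return host_matches(url, allowed)
    if blocked is not None:
        return not host_matches(url, blocked)
    return True


config = {"name": "web_fetch", "allowed_domains": ["example.com"]}
print(may_fetch(config, "https://docs.example.com/page"))  # True
print(may_fetch(config, "https://notexample.com/page"))  # False
```

The leading dot in the suffix check keeps `notexample.com` from matching `example.com`.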
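
The tool filters in `url_sources` accept a string shorthand or an object form. The sketch below shows both and approximates how a filter selects tools; `contributes_urls` and the custom tool name `lookup_order` are hypothetical.

```python
url_sources = {
    "user_input": "all",
    "client_tool_results": "none",  # shorthand for {"type": "none"}
    "server_tool_results": {
        "type": "only",
        "tools": [{"type": "tool_reference", "name": "web_search"}],
    },
}


def contributes_urls(tool_filter, tool_name):
    """Hypothetical helper: True if this tool's results contribute fetchable URLs."""
    if isinstance(tool_filter, str):
        tool_filter = {"type": tool_filter}  # expand the string shorthand
    kind = tool_filter["type"]
    if kind in ("all", "none"):
        return kind == "all"
    # Names are compared exactly, so the check is case-sensitive.
    listed = any(ref["name"] == tool_name for ref in tool_filter["tools"])
    return listed if kind == "only" else not listed


print(contributes_urls(url_sources["server_tool_results"], "web_search"))  # True
print(contributes_urls(url_sources["server_tool_results"], "web_fetch"))  # False
# lookup_order is a hypothetical custom tool name.
print(contributes_urls(url_sources["client_tool_results"], "lookup_order"))  # False
```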
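
Each `mcp_toolset` entry must name a server from `mcp_servers`. A small client-side check might look like the sketch below. The server name, URL, tool name, and `unknown_mcp_servers` helper are hypothetical, and the `mcp_servers` entry is assumed to use the same `type`, `name`, and `url` fields as the response object.

```python
# Hypothetical server and tool names; the entry shape mirrors the response object.
request_body = {
    "mcp_servers": [
        {"type": "url", "name": "tickets", "url": "https://mcp.example.com/mcp"},
    ],
    "tools": [
        {
            "type": "mcp_toolset",
            "mcp_server_name": "tickets",
            "default_config": {"permission_policy": {"type": "auto"}},
            "configs": [{"name": "delete_ticket", "enabled": False}],
        },
    ],
}


def unknown_mcp_servers(body):
    """Hypothetical helper: list toolset server names missing from mcp_servers."""
    known = {server["name"] for server in body.get("mcp_servers") or []}
    return [
        tool["mcp_server_name"]
        for tool in body.get("tools") or []
        if tool["type"] == "mcp_toolset" and tool["mcp_server_name"] not in known
    ]


print(unknown_mcp_servers(request_body))  # []
```

The check only sees servers present in the same body, so it is most useful when `mcp_servers` and `tools` are sent together.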
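
For custom tools, the client's next step depends on `evaluated_permission`. The sketch below defines a custom tool and branches on that decision. It assumes the values are the strings "allow", "ask", and "deny" and that the event carries `id` and `input` fields; the tool itself and the `confirm`, `run_tool`, and `send` callbacks are hypothetical stand-ins for client code.

```python
# Hypothetical custom tool definition for the tools array.
lookup_order = {
    "type": "custom",
    "name": "lookup_order",
    "description": "Look up an order by its ID.",
    "input_schema": {
        "type": "object",
        "properties": {"order_id": {"type": "string"}},
        "required": ["order_id"],
    },
    "permission_policy": {"type": "always_ask"},
}


def handle_custom_tool_use(event, confirm, run_tool, send):
    """Hypothetical handler for one agent.custom_tool_use event."""
    # Assumption: the decision is one of these strings; id and input are assumed fields.
    decision = event["evaluated_permission"]
    if decision == "deny":
        return  # the server closes the call with an error result
    if decision == "ask":
        approved = confirm(event)
        send("user.tool_confirmation", event["id"], approved)
        if not approved:
            return
    elif decision != "allow":
        raise ValueError(f"unexpected decision: {decision}")
    send("user.custom_tool_result", event["id"], run_tool(event["input"]))


sent = []
handle_custom_tool_use(
    {"id": "evt_1", "evaluated_permission": "ask", "input": {"order_id": "A1"}},
    confirm=lambda event: True,
    run_tool=lambda tool_input: f"order {tool_input['order_id']} found",
    send=lambda kind, event_id, payload: sent.append((kind, event_id, payload)),
)
print(sent)
```

Raising on an unrecognized decision keeps the client from running a tool it was not cleared to run.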
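
The `version` field supports optimistic concurrency: read the agent, send its version with the update, and retry if another writer got there first. A minimal sketch against an in-memory stand-in; `FakeAgentStore`, `VersionConflict`, and `add_skill` are hypothetical.

```python
import copy


class VersionConflict(Exception):
    """Hypothetical error standing in for the API's version-mismatch failure."""


class FakeAgentStore:
    """Hypothetical in-memory stand-in for the retrieve and update endpoints."""

    def __init__(self):
        self.agent = {"version": 1, "skills": []}

    def retrieve(self):
        return copy.deepcopy(self.agent)

    def update(self, body):
        changes = dict(body)
        expected = changes.pop("version", None)
        # An omitted version applies the update unconditionally.
        if expected is not None and expected != self.agent["version"]:
            raise VersionConflict("stale version")
        # An update that changes nothing returns the current version.
        if any(self.agent.get(key) != value for key, value in changes.items()):
            self.agent.update(changes)
            self.agent["version"] += 1
        return self.retrieve()


def add_skill(store, skill, attempts=3):
    """Append a skill; skills is a full replacement, so resend the existing ones."""
    for _ in range(attempts):
        current = store.retrieve()
        body = {"skills": current["skills"] + [skill], "version": current["version"]}
        try:
            return store.update(body)
        except VersionConflict:
            continue  # re-read the agent and try again
    raise VersionConflict("gave up after repeated conflicts")


store = FakeAgentStore()
updated = add_skill(store, {"type": "anthropic", "skill_id": "xlsx"})
print(updated)
```

Sending `version` matters most for full-replacement fields such as `skills` and `tools`, where an unconditional write could drop another writer's change.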

### Returns

- `BetaManagedAgentsAgent object`

  A Managed Agents `agent`.

  - `type: "agent"`

  - `id: string`

  - `archived_at: string or null`

    When the agent was archived. Null if not archived.

    format: date-time

  - `created_at: string`

    When the agent was created, as an RFC 3339 timestamp.

    format: date-time

  - `description: string or null`

  - `execution_identity: BetaManagedAgentsExecutionIdentity`

    Execution principal for runs of this agent. Always present; `{"type": "service_account"}` when runs carry no customer-named principal.

    - `BetaManagedAgentsAWSRoleExecutionIdentity object`

      An AWS IAM role principal as returned in API responses.

      - `type: "aws_role"`

      - `role_arn: string`

        The IAM role's ARN.

    - `BetaManagedAgentsServiceAccountExecutionIdentity object`

      The Anthropic-managed service account as returned in API responses.

      - `type: "service_account"`

  - `mcp_servers: array of BetaManagedAgentsMCPServerURLDefinition`

    - `type: "url"`

    - `name: string`

    - `url: string`

  - `metadata: map[string]`

  - `model: BetaManagedAgentsModelConfig`

    Model identifier and configuration.

    - `id: BetaManagedAgentsModel`

      The model that will power your agent.

      See [models](https://docs.anthropic.com/en/docs/models-overview) for additional details and options.

      - `"claude-opus-5-6"`

        Powerful intelligence for coding, knowledge work, and long-running agents

      - `"claude-sonnet-5-6"`

        Efficient model for coding and agents

      - `"claude-fable-5-2"`

        Built for the most ambitious work in coding, enterprise workflows, and the sciences

      - `"claude-haiku-5-5"`

        Fastest model for high-volume, real-time tasks

      - `"claude-sonnet-5-5"`

        Efficient model for coding and agents

      - `"claude-opus-5-5"`

        Powerful intelligence for coding, knowledge work, and long-running agents

      - `"claude-fable-5-1"`

        Frontier intelligence for ambitious tasks across coding, scientific discovery, and enterprise workflows

      - `"claude-sonnet-5"`

        Efficient model for coding and agents

      - `"claude-fable-5"`

        Next generation of intelligence for the hardest knowledge work and coding problems

      - `"claude-opus-5"`

        Powerful intelligence for long-running agents and coding

      - `"claude-opus-4-8"`

        Powerful intelligence for long-running agents and coding

      - `"claude-opus-4-7"`

        Powerful intelligence for long-running agents and coding

      - `"claude-opus-4-6"`

        Powerful intelligence for long-running agents and coding

      - `"claude-sonnet-4-6"`

        Best combination of speed and intelligence

      - `"claude-haiku-4-5"`

      - `"claude-haiku-4-5-20251001"`

      - `"claude-opus-4-5"`

        **Deprecated**: Will reach end-of-life on January 22, 2027. Please migrate to claude-opus-5-5. Visit https://docs.anthropic.com/en/docs/resources/model-deprecations for more information.

        Powerful intelligence for long-running agents and coding

      - `"claude-opus-4-5-20251101"`

        **Deprecated**: Will reach end-of-life on January 22, 2027. Please migrate to claude-opus-5-5. Visit https://docs.anthropic.com/en/docs/resources/model-deprecations for more information.

        Powerful intelligence for long-running agents and coding

      - `string`

    - `effort: optional BetaManagedAgentsEffortLow or BetaManagedAgentsEffortMedium or BetaManagedAgentsEffortHigh or 2 more`

      How hard Claude works on each inference call. One of `low`, `medium`, `high`, `xhigh`, `max`. Always present; resolved to the per-model default at save time when not supplied.

      - `BetaManagedAgentsEffortLow object`

        Low effort. Favors latency over reasoning depth.

        - `type: "low"`

      - `BetaManagedAgentsEffortMedium object`

        Medium effort. Balances latency and reasoning depth.

        - `type: "medium"`

      - `BetaManagedAgentsEffortHigh object`

        High effort. Favors reasoning depth.

        - `type: "high"`

      - `BetaManagedAgentsEffortXHigh object`

        Extra-high effort. Not all models accept this level.

        - `type: "xhigh"`

      - `BetaManagedAgentsEffortMax object`

        Maximum effort. Favors reasoning depth over latency.

        - `type: "max"`

    - `inference_geo: optional string`

      Geographic region for model inference. When unset, requests fall back to the workspace's `default_inference_geo`.

    - `speed: optional "standard" or "fast"`

      Inference speed mode. `fast` provides significantly faster output token generation at premium pricing. Defaults to `standard`. Not all models support `fast`; invalid combinations are rejected at create time.

      - `"standard"`

      - `"fast"`

  - `multiagent: BetaManagedAgentsMultiagent or null`

    Multiagent orchestration configuration. Null when the agent is single-threaded.

    - `BetaManagedAgentsMultiagentCoordinator object`

      Resolved coordinator topology with a concrete agent roster.

      - `type: "coordinator"`

      - `agents: array of BetaManagedAgentsAgentReference or BetaManagedAgentsAdvisor`

        Agents the coordinator may spawn as session threads, each resolved to a specific version.

        - `BetaManagedAgentsAgentReference object`

          A resolved agent reference with a concrete version.

          - `type: "agent"`

          - `id: string`

          - `version: number`

            format: int32

        - `BetaManagedAgentsAdvisor object`

          Platform advisor roster entry: a model the session's primary thread may consult mid-turn.

          - `type: "advisor"`

          - `model: string`

            The advisor model ID.

    - `BetaManagedAgentsMultiagent20261001 object`

      Resolved multiagent configuration with three members (`advisor`, `subagents`, and `workflows`), each enabled or disabled independently.

      - `type: "multiagent_20261001"`

      - `advisor: BetaManagedAgentsMultiagentAdvisor`

        Whether the session's primary thread can consult an advisor model.

        - `BetaManagedAgentsMultiagentAdvisorEnabled object`

          The session's primary thread can consult `model` mid-turn.

          - `type: "enabled"`

          - `model: string`

            The advisor model ID.

        - `BetaManagedAgentsMultiagentAdvisorDisabled object`

          The agent has no advisor.

          - `type: "disabled"`

      - `subagents: BetaManagedAgentsMultiagentSubagents`

        Whether the agent can spawn session threads.

        - `BetaManagedAgentsMultiagentSubagentsEnabled object`

          The agent can spawn session threads.

          - `type: "enabled"`

          - `inline_agents: BetaManagedAgentsMultiagentInlineAgents`

            Whether the agent can define inline agents, which are not saved, when it spawns session threads.

            - `BetaManagedAgentsMultiagentInlineAgentsEnabled object`

              The agent can define inline agents.

              - `type: "enabled"`

            - `BetaManagedAgentsMultiagentInlineAgentsDisabled object`

              The agent cannot define inline agents.

              - `type: "disabled"`

          - `predefined_agents: array of BetaManagedAgentsAgentReference`

            Saved agents that this agent can spawn as session threads, each resolved to a specific version.

            - `type: "agent"`

            - `id: string`

            - `version: number`

              format: int32

        - `BetaManagedAgentsMultiagentSubagentsDisabled object`

          The agent cannot spawn session threads.

          - `type: "disabled"`

      - `workflows: BetaManagedAgentsMultiagentWorkflows`

        Whether the agent can start workflow runs.

        - `BetaManagedAgentsMultiagentWorkflowsEnabled object`

          The agent can start workflow runs.

          - `type: "enabled"`

          - `inline_agents: BetaManagedAgentsMultiagentInlineAgents`

            Whether a run's plan can define inline (unsaved) agents.

          - `predefined_agents: array of BetaManagedAgentsAgentReference`

            Saved agents that a run's plan can use, each resolved to a specific version.

            - `type: "agent"`

            - `id: string`

            - `version: number`

              format: int32

        - `BetaManagedAgentsMultiagentWorkflowsDisabled object`

          The agent cannot start workflow runs.

          - `type: "disabled"`

  - `name: string`

  - `skills: array of BetaManagedAgentsAnthropicSkill or BetaManagedAgentsCustomSkill`

    - `BetaManagedAgentsAnthropicSkill object`

      A resolved Anthropic-managed skill.

      - `type: "anthropic"`

      - `skill_id: string`

      - `version: string`

    - `BetaManagedAgentsCustomSkill object`

      A resolved user-created custom skill.

      - `type: "custom"`

      - `skill_id: string`

      - `version: string`

  - `system: string or null`

  - `tools: array of BetaManagedAgentsAgentToolset20260401 or BetaManagedAgentsMCPToolset or BetaManagedAgentsCustomTool`

    - `BetaManagedAgentsAgentToolset20260401 object`

      - `type: "agent_toolset_20260401"`

      - `configs: array of BetaManagedAgentsAgentToolConfig`

        - `BetaManagedAgentsBashToolConfig object`

          Configuration for the bash tool.

          - `type: "bash"`

          - `enabled: boolean`

          - `name: "bash"`

          - `permission_policy: BetaManagedAgentsAlwaysAllowPolicy or BetaManagedAgentsAlwaysAskPolicy or BetaManagedAgentsAutoPolicy`

            Permission policy for tool execution.

            - `BetaManagedAgentsAlwaysAllowPolicy object`

              Tool calls are automatically approved without user confirmation.

              - `type: "always_allow"`

            - `BetaManagedAgentsAlwaysAskPolicy object`

              Tool calls require user confirmation before execution.

              - `type: "always_ask"`

            - `BetaManagedAgentsAutoPolicy object`

              The server evaluates each tool call individually, based on the tool, its input, and the session content so far. A call judged safe evaluates to allow, and a call judged high-risk evaluates to deny. If the server cannot reach a judgment, the call evaluates to ask or, for some causes, to deny (for example, when the organization is out of credits or has reached a spend limit).

              - `type: "auto"`

        - `BetaManagedAgentsEditToolConfig object`

          Configuration for the edit tool.

          - `type: "edit"`

          - `enabled: boolean`

          - `name: "edit"`

          - `permission_policy: BetaManagedAgentsAlwaysAllowPolicy or BetaManagedAgentsAlwaysAskPolicy or BetaManagedAgentsAutoPolicy`

            Permission policy for tool execution.

            - `BetaManagedAgentsAlwaysAllowPolicy object`

              Tool calls are automatically approved without user confirmation.

            - `BetaManagedAgentsAlwaysAskPolicy object`

              Tool calls require user confirmation before execution.

            - `BetaManagedAgentsAutoPolicy object`

              The server evaluates each tool call individually, based on the tool, its input, and the session content so far. A call judged safe evaluates to allow, and a call judged high-risk evaluates to deny. If the server cannot reach a judgment, the call evaluates to ask or, for some causes, to deny (for example, when the organization is out of credits or has reached a spend limit).

        - `BetaManagedAgentsReadToolConfig object`

          Configuration for the read tool.

          - `type: "read"`

          - `enabled: boolean`

          - `name: "read"`

          - `permission_policy: BetaManagedAgentsAlwaysAllowPolicy or BetaManagedAgentsAlwaysAskPolicy or BetaManagedAgentsAutoPolicy`

            Permission policy for tool execution.

            - `BetaManagedAgentsAlwaysAllowPolicy object`

              Tool calls are automatically approved without user confirmation.

            - `BetaManagedAgentsAlwaysAskPolicy object`

              Tool calls require user confirmation before execution.

            - `BetaManagedAgentsAutoPolicy object`

              The server evaluates each tool call individually, based on the tool, its input, and the session content so far. A call judged safe evaluates to allow, and a call judged high-risk evaluates to deny. If the server cannot reach a judgment, the call evaluates to ask or, for some causes, to deny (for example, when the organization is out of credits or has reached a spend limit).

        - `BetaManagedAgentsWriteToolConfig object`

          Configuration for the write tool.

          - `type: "write"`

          - `enabled: boolean`

          - `name: "write"`

          - `permission_policy: BetaManagedAgentsAlwaysAllowPolicy or BetaManagedAgentsAlwaysAskPolicy or BetaManagedAgentsAutoPolicy`

            Permission policy for tool execution.

            - `BetaManagedAgentsAlwaysAllowPolicy object`

              Tool calls are automatically approved without user confirmation.

            - `BetaManagedAgentsAlwaysAskPolicy object`

              Tool calls require user confirmation before execution.

            - `BetaManagedAgentsAutoPolicy object`

              The server evaluates each tool call individually, based on the tool, its input, and the session content so far. A call judged safe evaluates to allow, and a call judged high-risk evaluates to deny. If the server cannot reach a judgment, the call evaluates to ask or, for some causes, to deny (for example, when the organization is out of credits or has reached a spend limit).

        - `BetaManagedAgentsGlobToolConfig object`

          Configuration for the glob tool.

          - `type: "glob"`

          - `enabled: boolean`

          - `name: "glob"`

          - `permission_policy: BetaManagedAgentsAlwaysAllowPolicy or BetaManagedAgentsAlwaysAskPolicy or BetaManagedAgentsAutoPolicy`

            Permission policy for tool execution.

            - `BetaManagedAgentsAlwaysAllowPolicy object`

              Tool calls are automatically approved without user confirmation.

            - `BetaManagedAgentsAlwaysAskPolicy object`

              Tool calls require user confirmation before execution.

            - `BetaManagedAgentsAutoPolicy object`

              The server evaluates each tool call individually, based on the tool, its input, and the session content so far. A call judged safe evaluates to allow, and a call judged high-risk evaluates to deny. If the server cannot reach a judgment, the call evaluates to ask or, for some causes, to deny (for example, when the organization is out of credits or has reached a spend limit).

        - `BetaManagedAgentsGrepToolConfig object`

          Configuration for the grep tool.

          - `type: "grep"`

          - `enabled: boolean`

          - `name: "grep"`

          - `permission_policy: BetaManagedAgentsAlwaysAllowPolicy or BetaManagedAgentsAlwaysAskPolicy or BetaManagedAgentsAutoPolicy`

            Permission policy for tool execution.

            - `BetaManagedAgentsAlwaysAllowPolicy object`

              Tool calls are automatically approved without user confirmation.

            - `BetaManagedAgentsAlwaysAskPolicy object`

              Tool calls require user confirmation before execution.

            - `BetaManagedAgentsAutoPolicy object`

              The server evaluates each tool call individually, based on the tool, its input, and the session content so far. A call judged safe evaluates to allow, and a call judged high-risk evaluates to deny. If the server cannot reach a judgment, the call evaluates to ask or, for some causes, to deny (for example, when the organization is out of credits or has reached a spend limit).

        - `BetaManagedAgentsWebFetchToolConfig object`

          Configuration for the `web_fetch` tool.

          - `type: "web_fetch"`

          - `enabled: boolean`

          - `name: "web_fetch"`

          - `permission_policy: BetaManagedAgentsAlwaysAllowPolicy or BetaManagedAgentsAlwaysAskPolicy or BetaManagedAgentsAutoPolicy`

            Permission policy for tool execution.

            - `BetaManagedAgentsAlwaysAllowPolicy object`

              Tool calls are automatically approved without user confirmation.

            - `BetaManagedAgentsAlwaysAskPolicy object`

              Tool calls require user confirmation before execution.

            - `BetaManagedAgentsAutoPolicy object`

              The server evaluates each tool call individually, based on the tool, its input, and the session content so far. A call judged safe evaluates to allow, and a call judged high-risk evaluates to deny. If the server cannot reach a judgment, the call evaluates to ask or, for some causes, to deny (for example, when the organization is out of credits or has reached a spend limit).

          - `url_sources: BetaManagedAgentsWebFetchURLSources or null`

            Which sources contribute URLs the tool may fetch, always in the object form. Null when not set, which allows every source.

            - `client_tool_results: BetaManagedAgentsWebFetchURLSourceToolFilter or null`

              Which custom tools' results contribute URLs that may be fetched. Null when not set, which allows every custom tool's results.

              - `BetaManagedAgentsWebFetchURLSourceAll object`

                Every URL from this source may be fetched. This is the default.

                - `type: "all"`

              - `BetaManagedAgentsWebFetchURLSourceNone object`

                This source contributes no URLs that may be fetched.

                - `type: "none"`

              - `BetaManagedAgentsWebFetchURLSourceOnly object`

                Only the named tools' results contribute URLs that may be fetched.

                - `type: "only"`

                - `tools: array of BetaManagedAgentsWebFetchURLSourceToolReference`

                  The tools whose results contribute. Between 1 and 128 entries, each with a unique name. An empty list is rejected; use `"none"` to exclude every tool's results.

                  - `type: "tool_reference"`

                    Must be "tool_reference".

                  - `name: string`

                    Name of the tool. Matching is exact and case-sensitive.

                    minLength: 1, maxLength: 128

              - `BetaManagedAgentsWebFetchURLSourceExcept object`

                Every tool's results contribute URLs that may be fetched, except the named tools' results.

                - `type: "except"`

                - `tools: array of BetaManagedAgentsWebFetchURLSourceToolReference`

                  The tools whose results do not contribute. Between 1 and 128 entries, each with a unique name. An empty list is rejected; use `"all"` to include every tool's results.

                  - `type: "tool_reference"`

                    Must be "tool_reference".

                  - `name: string`

                    Name of the tool. Matching is exact and case-sensitive.

                    minLength: 1, maxLength: 128

            - `server_tool_results: BetaManagedAgentsWebFetchURLSourceToolFilter or null`

              Which server tools' results (`web_search`, `web_fetch`) contribute URLs that may be fetched. Null when not set, which allows both.

            - `user_input: BetaManagedAgentsWebFetchURLSourceUserInput or null`

              Whether URLs in the text of user messages may be fetched. Null when not set, which allows them.

              - `BetaManagedAgentsWebFetchURLSourceAll object`

                Every URL from this source may be fetched. This is the default.

              - `BetaManagedAgentsWebFetchURLSourceNone object`

                This source contributes no URLs that may be fetched.

          - `allowed_domains: optional array of string`

          - `blocked_domains: optional array of string`

          - `max_content_tokens: optional number or null`

            format: int32

        - `BetaManagedAgentsWebSearchToolConfig object`

          Configuration for the `web_search` tool.

          - `type: "web_search"`

          - `enabled: boolean`

          - `name: "web_search"`

          - `permission_policy: BetaManagedAgentsAlwaysAllowPolicy or BetaManagedAgentsAlwaysAskPolicy or BetaManagedAgentsAutoPolicy`

            Permission policy for tool execution.

            - `BetaManagedAgentsAlwaysAllowPolicy object`

              Tool calls are automatically approved without user confirmation.

            - `BetaManagedAgentsAlwaysAskPolicy object`

              Tool calls require user confirmation before execution.

            - `BetaManagedAgentsAutoPolicy object`

              The server evaluates each tool call individually, based on the tool, its input, and the session content so far. A call judged safe evaluates to allow, and a call judged high-risk evaluates to deny. If the server cannot reach a judgment, the call evaluates to ask or, for some causes, to deny (for example, when the organization is out of credits or has reached a spend limit).

          - `allowed_domains: optional array of string`

          - `blocked_domains: optional array of string`

          - `user_location: optional BetaManagedAgentsUserLocation or null`

            Approximate user location for search result localization.

            - `type: "approximate"`

              Location precision. Only "approximate" is supported.

            - `city: optional string or null`

              City name.

              minLength: 1, maxLength: 255

            - `country: optional string or null`

              Two-letter ISO 3166-1 country code, uppercase.

              pattern: ^[A-Z]{2}$

            - `region: optional string or null`

              Region or state name.

              minLength: 1, maxLength: 255

            - `timezone: optional string or null`

              IANA timezone identifier, e.g. "America/Los_Angeles".

              minLength: 1, maxLength: 255

      - `default_config: BetaManagedAgentsAgentToolsetDefaultConfig`

        Resolved default configuration for agent tools.

        - `enabled: boolean`

        - `permission_policy: BetaManagedAgentsAlwaysAllowPolicy or BetaManagedAgentsAlwaysAskPolicy or BetaManagedAgentsAutoPolicy`

          Permission policy for tool execution.

          - `BetaManagedAgentsAlwaysAllowPolicy object`

            Tool calls are automatically approved without user confirmation.

          - `BetaManagedAgentsAlwaysAskPolicy object`

            Tool calls require user confirmation before execution.

          - `BetaManagedAgentsAutoPolicy object`

            The server evaluates each tool call individually, based on the tool, its input, and the session content so far. A call judged safe evaluates to allow, and a call judged high-risk evaluates to deny. If the server cannot reach a judgment, the call evaluates to ask or, for some causes, to deny (for example, when the organization is out of credits or has reached a spend limit).

    - `BetaManagedAgentsMCPToolset object`

      - `type: "mcp_toolset"`

      - `configs: array of BetaManagedAgentsMCPToolConfig`

        - `enabled: boolean`

        - `name: string`

        - `permission_policy: BetaManagedAgentsAlwaysAllowPolicy or BetaManagedAgentsAlwaysAskPolicy or BetaManagedAgentsAutoPolicy`

          Permission policy for tool execution.

          - `BetaManagedAgentsAlwaysAllowPolicy object`

            Tool calls are automatically approved without user confirmation.

          - `BetaManagedAgentsAlwaysAskPolicy object`

            Tool calls require user confirmation before execution.

          - `BetaManagedAgentsAutoPolicy object`

            The server evaluates each tool call individually, based on the tool, its input, and the session content so far. A call judged safe evaluates to allow, and a call judged high-risk evaluates to deny. If the server cannot reach a judgment, the call evaluates to ask or, for some causes, to deny (for example, when the organization is out of credits or has reached a spend limit).

      - `default_config: BetaManagedAgentsMCPToolsetDefaultConfig`

        Resolved default configuration for all tools from an MCP server.

        - `enabled: boolean`

        - `permission_policy: BetaManagedAgentsAlwaysAllowPolicy or BetaManagedAgentsAlwaysAskPolicy or BetaManagedAgentsAutoPolicy`

          Permission policy for tool execution.

          - `BetaManagedAgentsAlwaysAllowPolicy object`

            Tool calls are automatically approved without user confirmation.

          - `BetaManagedAgentsAlwaysAskPolicy object`

            Tool calls require user confirmation before execution.

          - `BetaManagedAgentsAutoPolicy object`

            The server evaluates each tool call individually, based on the tool, its input, and the session content so far. A call judged safe evaluates to allow, and a call judged high-risk evaluates to deny. If the server cannot reach a judgment, the call evaluates to ask or, for some causes, to deny (for example, when the organization is out of credits or has reached a spend limit).

      - `mcp_server_name: string`

    - `BetaManagedAgentsCustomTool object`

      A custom tool as returned in API responses.

      - `type: "custom"`

      - `description: string`

      - `input_schema: BetaManagedAgentsCustomToolInputSchema`

        JSON Schema for custom tool input parameters.

        - `type: "object"`

        - `properties: optional map[unknown] or null`

        - `required: optional array of string or null`

      - `name: string`

      - `permission_policy: optional BetaManagedAgentsAlwaysAllowPolicy or BetaManagedAgentsAlwaysAskPolicy or BetaManagedAgentsAutoPolicy`

        Permission policy for this tool. May be absent if none was set, which is equivalent to `always_allow`.

        - `BetaManagedAgentsAlwaysAllowPolicy object`

          Tool calls are automatically approved without user confirmation.

        - `BetaManagedAgentsAlwaysAskPolicy object`

          Tool calls require user confirmation before execution.

        - `BetaManagedAgentsAutoPolicy object`

          The server evaluates each tool call individually, based on the tool, its input, and the session content so far. A call judged safe evaluates to allow, and a call judged high-risk evaluates to deny. If the server cannot reach a judgment, the call evaluates to ask or, for some causes, to deny (for example, when the organization is out of credits or has reached a spend limit).

  - `updated_at: string`

    A timestamp in RFC 3339 format.

    format: date-time

  - `version: number`

    The agent's current version. Starts at 1 and increments when the agent is modified.

    format: int32
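
The `multiagent_20261001` variant nests several tagged unions, so a concrete value can be easier to read than the schema. The following is a minimal sketch that prints one possible resolved value using only the fields listed above. The helper `print_multiagent`, the agent ID `agent_example_worker`, and its version are hypothetical, and using `claude-opus-5-5` as the advisor model is an assumption.

```bash
# Hypothetical helper: prints a resolved multiagent value in the response shape.
print_multiagent() {
  advisor_model=$1   # model the primary thread can consult mid-turn
  worker_id=$2       # saved agent that can be spawned as a session thread
  worker_version=$3  # references resolve to a concrete int32 version
  cat <<JSON
{
  "type": "multiagent_20261001",
  "advisor": { "type": "enabled", "model": "$advisor_model" },
  "subagents": {
    "type": "enabled",
    "inline_agents": { "type": "disabled" },
    "predefined_agents": [
      { "type": "agent", "id": "$worker_id", "version": $worker_version }
    ]
  },
  "workflows": { "type": "disabled" }
}
JSON
}

# Assumed values: the advisor model choice, agent ID, and version are illustrative.
print_multiagent claude-opus-5-5 agent_example_worker 3
```

Each member carries its own `type`, so this value enables the advisor and subagents while leaving workflows off.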
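
The `all`, `none`, `only`, and `except` filters under `url_sources` decide which tools' results contribute fetchable URLs. The sketch below models those rules as described in this schema; it is an illustration, not the server's implementation. The helper `url_source_allows` and the tool name `lookup_docs` are hypothetical.

```bash
# Hypothetical helper: succeeds if TOOL's results contribute fetchable URLs.
# Usage: url_source_allows FILTER_TYPE TOOL [LISTED_TOOL_NAME...]
url_source_allows() {
  filter_type=$1
  tool=$2
  shift 2

  # Names are compared exactly, so the match is case-sensitive.
  listed=false
  for name in "$@"; do
    if [ "$name" = "$tool" ]; then listed=true; fi
  done

  case "$filter_type" in
    null|all) return 0 ;;              # an unset filter behaves like "all"
    none)     return 1 ;;
    only)     [ "$listed" = true ] ;;  # only the named tools contribute
    except)   [ "$listed" = false ] ;; # every tool but the named ones
    *)        return 2 ;;              # unknown filter type
  esac
}

# "lookup_docs" is a hypothetical custom tool name.
if url_source_allows only Lookup_Docs lookup_docs; then
  echo allowed
else
  echo blocked  # prints "blocked": the letter case differs
fi
```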
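
The `user_location` fields of the `web_search` tool carry pattern and length constraints. A minimal sketch of checking two of them before building the object might look like this; `print_user_location` is a hypothetical helper, and it assumes its inputs contain no characters that need JSON escaping.

```bash
# Hypothetical helper: checks country and timezone, then prints a user_location.
# Assumption: the arguments need no JSON escaping.
print_user_location() {
  country=$1
  timezone=$2

  # country must match ^[A-Z]{2}$; LC_ALL=C keeps the range ASCII-only.
  if ! printf '%s\n' "$country" | LC_ALL=C grep -Eq '^[A-Z]{2}$'; then
    echo "country must be two uppercase letters" >&2
    return 1
  fi

  # timezone has minLength 1 and maxLength 255.
  if [ "${#timezone}" -lt 1 ] || [ "${#timezone}" -gt 255 ]; then
    echo "timezone must be 1 to 255 characters" >&2
    return 1
  fi

  printf '{"type": "approximate", "country": "%s", "timezone": "%s"}\n' \
    "$country" "$timezone"
}

print_user_location US America/Los_Angeles
```

The pattern check confirms only the format; it does not verify that the code is an assigned ISO 3166-1 country code.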

### Example

```bash
curl https://api.anthropic.com/v1/agents/$AGENT_ID \
    -H 'Content-Type: application/json' \
    -H 'anthropic-version: 2026-10-21' \
    -H 'anthropic-beta: managed-agents-2026-04-01' \
    -H "Authorization: Bearer $ANTHROPIC_API_KEY" \
    -d '{
          "description": "updated",
          "system": "You are a general-purpose agent that can research, write code, run commands, and use connected tools to complete the user'\''s task end to end.",
          "version": 1
        }'
```

#### Response (200)

```json
{
  "id": "agent_011CZkYpogX7uDKUyvBTophP",
  "archived_at": null,
  "created_at": "2026-03-15T10:00:00Z",
  "description": "A general-purpose starter agent.",
  "execution_identity": {
    "type": "service_account"
  },
  "mcp_servers": [
    {
      "name": "example-mcp",
      "type": "url",
      "url": "https://example-server.modelcontextprotocol.io/sse"
    }
  ],
  "metadata": {
    "foo": "bar"
  },
  "model": {
    "id": "claude-opus-5-5",
    "effort": {
      "type": "low"
    },
    "inference_geo": "inference_geo",
    "speed": "standard"
  },
  "multiagent": null,
  "name": "My First Agent",
  "skills": [
    {
      "skill_id": "xlsx",
      "type": "anthropic",
      "version": "1"
    },
    {
      "skill_id": "skill_011CZkZFNu9hAbo3jZPRgTmx",
      "type": "custom",
      "version": "2"
    }
  ],
  "system": "You are a general-purpose agent that can research, write code, run commands, and use connected tools to complete the user's task end to end.",
  "tools": [
    {
      "configs": [],
      "default_config": {
        "enabled": true,
        "permission_policy": {
          "type": "always_ask"
        }
      },
      "type": "agent_toolset_20260401"
    }
  ],
  "type": "agent",
  "updated_at": "2026-03-15T10:00:00Z",
  "version": 1
}
```
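
The sample response sets `permission_policy` to `always_ask`. A client that displays these policies might map each `type` to its behavior as in the sketch below, which also treats an absent policy on a custom tool as `always_allow`. The helper `describe_policy` and its output strings are hypothetical.

```bash
# Hypothetical helper: summarizes a permission_policy type.
# An empty argument stands for a custom tool with no policy set.
describe_policy() {
  case "${1:-always_allow}" in
    always_allow) echo "approved automatically" ;;
    always_ask)   echo "needs user confirmation" ;;
    auto)         echo "decided by the server per call" ;;
    *)            echo "unknown policy: $1" >&2; return 1 ;;
  esac
}

describe_policy always_ask  # prints "needs user confirmation"
describe_policy ""          # prints "approved automatically"
```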

### Example (Claude Platform on AWS)

```bash
curl https://aws-external-anthropic.$AWS_REGION.api.aws/v1/agents/$AGENT_ID \
    -H 'Content-Type: application/json' \
    -H 'anthropic-version: 2026-10-21' \
    -H 'anthropic-beta: managed-agents-2026-04-01' \
    --aws-sigv4 "aws:amz:$AWS_REGION:aws-external-anthropic" \
    --user "$AWS_ACCESS_KEY_ID:$AWS_SECRET_ACCESS_KEY" \
    -H "x-amz-security-token: $AWS_SESSION_TOKEN" \
    -H "anthropic-workspace-id: $ANTHROPIC_AWS_WORKSPACE_ID" \
    -d '{
          "description": "updated",
          "system": "You are a general-purpose agent that can research, write code, run commands, and use connected tools to complete the user'\''s task end to end.",
          "version": 1
        }'
```

### Example (Google Cloud, Anthropic managed)

```bash
curl https://claude.googleapis.com/v1/projects/$ANTHROPIC_GOOGLE_CLOUD_PROJECT/locations/global/workspaces/$ANTHROPIC_GOOGLE_CLOUD_WORKSPACE_ID/invoke/v1/agents/$AGENT_ID \
    -H 'Content-Type: application/json' \
    -H 'anthropic-version: 2026-10-21' \
    -H 'anthropic-beta: managed-agents-2026-04-01' \
    -H "Authorization: Bearer $(gcloud auth application-default print-access-token)" \
    -d '{
          "description": "updated",
          "system": "You are a general-purpose agent that can research, write code, run commands, and use connected tools to complete the user'\''s task end to end.",
          "version": 1
        }'
```

## Archive Agent

**POST** `/v1/agents/{agent_id}/archive`

Archives the agent identified by `agent_id`.

### Path parameters

- `agent_id: string`

  Unique identifier of the agent to archive.

### Headers

- `"anthropic-version": optional string`

  The version of the Claude API you want to use.

  Read more about versioning and our version history [here](https://platform.claude.com/docs/en/api/versioning?sdk=http).

- `"anthropic-beta": optional array of AnthropicBeta`

  This endpoint is in beta: requests must send `managed-agents-2026-04-01` in this header.

  - `string`

  - `"computer-use-2024-10-22"`

  - `"computer-use-2025-01-24"`

  - `"output-128k-2025-02-19"`

  - `"mcp-client-2025-04-04"`

  - `"mcp-client-2025-11-20"`

  - `"dev-full-thinking-2025-05-14"`

  - `"interleaved-thinking-2025-05-14"`

  - `"code-execution-2025-05-22"`

  - `"context-1m-2025-08-07"`

  - `"context-management-2025-06-27"`

  - `"model-context-window-exceeded-2025-08-26"`

  - `"fast-mode-2026-02-01"`

  - `"output-300k-2026-03-24"`

  - `"user-profiles-2026-03-24"`

  - `"user-profiles-2026-08-18"`

  - `"user-profiles-2026-09-04"`

  - `"advisor-tool-2026-03-01"`

  - `"managed-agents-2026-04-01"`

  - `"dreaming-2026-04-21"`

  - `"thinking-token-count-2026-05-13"`

  - `"server-side-fallback-2026-06-01"`

  - `"server-side-fallback-2026-07-01"`

  - `"fallback-credit-2026-06-01"`

  - `"fallback-credit-2026-07-01"`

  - `"agent-memory-2026-07-22"`

  - `"mid-conversation-tool-changes-2026-07-01"`

  - `"compact-2026-01-12"`

  - `"computer-use-2025-11-24"`

  - `"mcp-tunnels-2026-06-22"`

  - `"structured-outputs-2025-11-13"`

  - `"task-budgets-2026-03-13"`

  - `"thinking-display-updates-2026-08-18"`

  - `"mid-conversation-output-config-2026-07-01"`

  - `"thinking-binding-controls-2026-08-01"`

  - `"mid-conversation-system-clear-at-2026-08-21"`

  - `"compact-2026-09-04"`

  - `"inline-tools-2026-09-15"`

  - `"mcp-client-2026-09-15"`

  - `"ce-plugins-2026-09-01"`

  - `"spend-limit-reads-2026-09-26"`

  - `"telemetry-destinations-2026-08-11"`

  - `"webhooks-2026-10-07"`

  - `"admin-user-sign-out-2026-10-08"`

  - `"message-threads-2026-08-12"`

  - `"analytics-usage-cost-2026-08-24"`

  - `"experimental-claude-tag-2026-10-21"`

  - `"admin-ip-allowlist-2026-10-22"`

  - `"ce-claude-code-managed-settings-2026-10-06"`

  - `"ce-connectors-2026-09-16"`

  - `"ce-project-tags-2026-10-09"`

  - `"efs-2026-10-01"`

  - `"google-managed-data-controls-2026-09-01"`

  - `"mcp-client-2026-11-21"`

  - `"platform-efs-attestation-2026-11-05"`

  - `"resumption-2026-10-08"`

  - `"thinking-display-titles-2026-12-01"`

  - `"user-profiles-billing-2026-10-01"`

- `"anthropic-workspace-id": optional string`

  Optional header to select the Workspace for this request. The value is a Workspace ID (for example, `wrkspc_011CZkZaBF1tNoB5wlCeusgy`).

  Only needed for credentials that can act on more than one Workspace. A credential that belongs to a specific Workspace may omit it; if sent, it must match that Workspace.
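
The path parameter and headers above can be combined as in this minimal sketch, which sends `anthropic-workspace-id` only when a Workspace ID is given. The wrapper `archive_agent` is hypothetical. The base URL, `anthropic-version` value, and bearer authentication are assumed to match the earlier `curl` examples on this page, and the request is assumed to need no body.

```bash
# Hypothetical wrapper. Usage: archive_agent AGENT_ID [WORKSPACE_ID]
archive_agent() {
  agent_id=$1
  workspace_id=${2:-}

  # Assumption: no request body, so POST is set explicitly with -X.
  set -- -X POST \
    -H 'anthropic-version: 2026-10-21' \
    -H 'anthropic-beta: managed-agents-2026-04-01' \
    -H "Authorization: Bearer $ANTHROPIC_API_KEY"

  # Needed only for credentials that can act on more than one Workspace.
  if [ -n "$workspace_id" ]; then
    set -- "$@" -H "anthropic-workspace-id: $workspace_id"
  fi

  curl "https://api.anthropic.com/v1/agents/$agent_id/archive" "$@"
}
```

For example: `archive_agent "$AGENT_ID" wrkspc_011CZkZaBF1tNoB5wlCeusgy`.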

### Returns

- `BetaManagedAgentsAgent object`

  A Managed Agents `agent`.

  - `type: "agent"`

  - `id: string`

  - `archived_at: string or null`

    When the agent was archived. Null if not archived.

    format: date-time

  - `created_at: string`

    A timestamp in RFC 3339 format.

    format: date-time

  - `description: string or null`

  - `execution_identity: BetaManagedAgentsExecutionIdentity`

    Execution principal for runs of this agent. Always present; `{"type": "service_account"}` when runs carry no customer-named principal.

    - `BetaManagedAgentsAWSRoleExecutionIdentity object`

      An AWS IAM role principal as returned in API responses.

      - `type: "aws_role"`

      - `role_arn: string`

        The IAM role's ARN.

    - `BetaManagedAgentsServiceAccountExecutionIdentity object`

      The Anthropic-managed service account as returned in API responses.

      - `type: "service_account"`

  - `mcp_servers: array of BetaManagedAgentsMCPServerURLDefinition`

    - `type: "url"`

    - `name: string`

    - `url: string`

  - `metadata: map[string]`

  - `model: BetaManagedAgentsModelConfig`

    Model identifier and configuration.

    - `id: BetaManagedAgentsModel`

      The model that will power your agent.

      See [models](https://docs.anthropic.com/en/docs/models-overview) for additional details and options.

      - `"claude-opus-5-6"`

        Powerful intelligence for coding, knowledge work, and long-running agents

      - `"claude-sonnet-5-6"`

        Efficient model for coding and agents

      - `"claude-fable-5-2"`

        Built for the most ambitious work in coding, enterprise workflows, and the sciences

      - `"claude-haiku-5-5"`

        Fastest model for high-volume, real-time tasks

      - `"claude-sonnet-5-5"`

        Efficient model for coding and agents

      - `"claude-opus-5-5"`

        Powerful intelligence for coding, knowledge work, and long-running agents

      - `"claude-fable-5-1"`

        Frontier intelligence for ambitious tasks across coding, scientific discovery, and enterprise workflows

      - `"claude-sonnet-5"`

        Efficient model for coding and agents

      - `"claude-fable-5"`

        Next generation of intelligence for the hardest knowledge work and coding problems

      - `"claude-opus-5"`

        Powerful intelligence for long-running agents and coding

      - `"claude-opus-4-8"`

        Powerful intelligence for long-running agents and coding

      - `"claude-opus-4-7"`

        Powerful intelligence for long-running agents and coding

      - `"claude-opus-4-6"`

        Powerful intelligence for long-running agents and coding

      - `"claude-sonnet-4-6"`

        Best combination of speed and intelligence

      - `"claude-haiku-4-5"`

      - `"claude-haiku-4-5-20251001"`

      - `"claude-opus-4-5"`

        **Deprecated**: Will reach end-of-life on January 22, 2027. Please migrate to `claude-opus-5-5`. See [model deprecations](https://docs.anthropic.com/en/docs/resources/model-deprecations) for more information.

        Powerful intelligence for long-running agents and coding

      - `"claude-opus-4-5-20251101"`

        **Deprecated**: Will reach end-of-life on January 22, 2027. Please migrate to `claude-opus-5-5`. See [model deprecations](https://docs.anthropic.com/en/docs/resources/model-deprecations) for more information.

        Powerful intelligence for long-running agents and coding

      - `string`

    - `effort: optional BetaManagedAgentsEffortLow or BetaManagedAgentsEffortMedium or BetaManagedAgentsEffortHigh or 2 more`

      How hard Claude works on each inference call. One of `low`, `medium`, `high`, `xhigh`, `max`. Always present; resolved to the per-model default at save time when not supplied.

      - `BetaManagedAgentsEffortLow object`

        Low effort. Favors latency over reasoning depth.

        - `type: "low"`

      - `BetaManagedAgentsEffortMedium object`

        Medium effort. Balances latency and reasoning depth.

        - `type: "medium"`

      - `BetaManagedAgentsEffortHigh object`

        High effort. Favors reasoning depth.

        - `type: "high"`

      - `BetaManagedAgentsEffortXHigh object`

        Extra-high effort. Not all models accept this level.

        - `type: "xhigh"`

      - `BetaManagedAgentsEffortMax object`

        Maximum effort. Favors reasoning depth over latency.

        - `type: "max"`

    - `inference_geo: optional string`

      Geographic region for model inference. When unset, requests fall back to the workspace's `default_inference_geo`.

    - `speed: optional "standard" or "fast"`

      Inference speed mode. `fast` provides significantly faster output token generation at premium pricing. Defaults to `standard`. Not all models support `fast`; invalid combinations are rejected at create time.

      - `"standard"`

      - `"fast"`

  - `multiagent: BetaManagedAgentsMultiagent or null`

    Multiagent orchestration configuration. Null when the agent is single-threaded.

    - `BetaManagedAgentsMultiagentCoordinator object`

      Resolved coordinator topology with a concrete agent roster.

      - `type: "coordinator"`

      - `agents: array of BetaManagedAgentsAgentReference or BetaManagedAgentsAdvisor`

        Agents the coordinator may spawn as session threads, each resolved to a specific version.

        - `BetaManagedAgentsAgentReference object`

          A resolved agent reference with a concrete version.

          - `type: "agent"`

          - `id: string`

          - `version: number`

            format: int32

        - `BetaManagedAgentsAdvisor object`

          Platform advisor roster entry: a model the session's primary thread may consult mid-turn.

          - `type: "advisor"`

          - `model: string`

            The advisor model ID.

    - `BetaManagedAgentsMultiagent20261001 object`

      Resolved multiagent configuration with three members (`advisor`, `subagents`, and `workflows`), each enabled or disabled independently.

      - `type: "multiagent_20261001"`

      - `advisor: BetaManagedAgentsMultiagentAdvisor`

        Whether the session's primary thread can consult an advisor model.

        - `BetaManagedAgentsMultiagentAdvisorEnabled object`

          The session's primary thread can consult `model` mid-turn.

          - `type: "enabled"`

          - `model: string`

            The advisor model ID.

        - `BetaManagedAgentsMultiagentAdvisorDisabled object`

          The agent has no advisor.

          - `type: "disabled"`

      - `subagents: BetaManagedAgentsMultiagentSubagents`

        Whether the agent can spawn session threads.

        - `BetaManagedAgentsMultiagentSubagentsEnabled object`

          The agent can spawn session threads.

          - `type: "enabled"`

          - `inline_agents: BetaManagedAgentsMultiagentInlineAgents`

            Whether the agent can define inline (unsaved) agents when it spawns session threads.

            - `BetaManagedAgentsMultiagentInlineAgentsEnabled object`

              The agent can define inline agents.

              - `type: "enabled"`

            - `BetaManagedAgentsMultiagentInlineAgentsDisabled object`

              The agent cannot define inline agents.

              - `type: "disabled"`

          - `predefined_agents: array of BetaManagedAgentsAgentReference`

            Saved agents that this agent can spawn as session threads, each resolved to a specific version.

            - `type: "agent"`

            - `id: string`

            - `version: number`

              format: int32

        - `BetaManagedAgentsMultiagentSubagentsDisabled object`

          The agent cannot spawn session threads.

          - `type: "disabled"`

      - `workflows: BetaManagedAgentsMultiagentWorkflows`

        Whether the agent can start workflow runs.

        - `BetaManagedAgentsMultiagentWorkflowsEnabled object`

          The agent can start workflow runs.

          - `type: "enabled"`

          - `inline_agents: BetaManagedAgentsMultiagentInlineAgents`

            Whether a run's plan can define inline (unsaved) agents.

          - `predefined_agents: array of BetaManagedAgentsAgentReference`

            Saved agents that a run's plan can use, each resolved to a specific version.

            - `type: "agent"`

            - `id: string`

            - `version: number`

              format: int32

        - `BetaManagedAgentsMultiagentWorkflowsDisabled object`

          The agent cannot start workflow runs.

          - `type: "disabled"`

  - `name: string`

  - `skills: array of BetaManagedAgentsAnthropicSkill or BetaManagedAgentsCustomSkill`

    - `BetaManagedAgentsAnthropicSkill object`

      A resolved Anthropic-managed skill.

      - `type: "anthropic"`

      - `skill_id: string`

      - `version: string`

    - `BetaManagedAgentsCustomSkill object`

      A resolved user-created custom skill.

      - `type: "custom"`

      - `skill_id: string`

      - `version: string`

  - `system: string or null`

  - `tools: array of BetaManagedAgentsAgentToolset20260401 or BetaManagedAgentsMCPToolset or BetaManagedAgentsCustomTool`

    - `BetaManagedAgentsAgentToolset20260401 object`

      - `type: "agent_toolset_20260401"`

      - `configs: array of BetaManagedAgentsAgentToolConfig`

        - `BetaManagedAgentsBashToolConfig object`

          Configuration for the `bash` tool.

          - `type: "bash"`

          - `enabled: boolean`

          - `name: "bash"`

          - `permission_policy: BetaManagedAgentsAlwaysAllowPolicy or BetaManagedAgentsAlwaysAskPolicy or BetaManagedAgentsAutoPolicy`

            Permission policy for tool execution.

            - `BetaManagedAgentsAlwaysAllowPolicy object`

              Tool calls are automatically approved without user confirmation.

              - `type: "always_allow"`

            - `BetaManagedAgentsAlwaysAskPolicy object`

              Tool calls require user confirmation before execution.

              - `type: "always_ask"`

            - `BetaManagedAgentsAutoPolicy object`

              The server evaluates each tool call individually, using the tool, its input, and the session content so far to judge whether the call is safe to execute or high-risk. Safe calls evaluate to allow, and high-risk calls evaluate to deny. A call the server cannot judge evaluates to ask or, for some causes, to deny (for example, when the organization is out of credits or has reached a spend limit).

              - `type: "auto"`

        - `BetaManagedAgentsEditToolConfig object`

          Configuration for the `edit` tool.

          - `type: "edit"`

          - `enabled: boolean`

          - `name: "edit"`

          - `permission_policy: BetaManagedAgentsAlwaysAllowPolicy or BetaManagedAgentsAlwaysAskPolicy or BetaManagedAgentsAutoPolicy`

            Permission policy for tool execution.

            - `BetaManagedAgentsAlwaysAllowPolicy object`

              Tool calls are automatically approved without user confirmation.

            - `BetaManagedAgentsAlwaysAskPolicy object`

              Tool calls require user confirmation before execution.

            - `BetaManagedAgentsAutoPolicy object`

              The server evaluates each tool call individually, using the tool, its input, and the session content so far to judge whether the call is safe to execute or high-risk. Safe calls evaluate to allow, and high-risk calls evaluate to deny. A call the server cannot judge evaluates to ask or, for some causes, to deny (for example, when the organization is out of credits or has reached a spend limit).

        - `BetaManagedAgentsReadToolConfig object`

          Configuration for the `read` tool.

          - `type: "read"`

          - `enabled: boolean`

          - `name: "read"`

          - `permission_policy: BetaManagedAgentsAlwaysAllowPolicy or BetaManagedAgentsAlwaysAskPolicy or BetaManagedAgentsAutoPolicy`

            Permission policy for tool execution.

            - `BetaManagedAgentsAlwaysAllowPolicy object`

              Tool calls are automatically approved without user confirmation.

            - `BetaManagedAgentsAlwaysAskPolicy object`

              Tool calls require user confirmation before execution.

            - `BetaManagedAgentsAutoPolicy object`

              The server evaluates each tool call individually, using the tool, its input, and the session content so far to judge whether the call is safe to execute or high-risk. Safe calls evaluate to allow, and high-risk calls evaluate to deny. A call the server cannot judge evaluates to ask or, for some causes, to deny (for example, when the organization is out of credits or has reached a spend limit).

        - `BetaManagedAgentsWriteToolConfig object`

          Configuration for the `write` tool.

          - `type: "write"`

          - `enabled: boolean`

          - `name: "write"`

          - `permission_policy: BetaManagedAgentsAlwaysAllowPolicy or BetaManagedAgentsAlwaysAskPolicy or BetaManagedAgentsAutoPolicy`

            Permission policy for tool execution.

            - `BetaManagedAgentsAlwaysAllowPolicy object`

              Tool calls are automatically approved without user confirmation.

            - `BetaManagedAgentsAlwaysAskPolicy object`

              Tool calls require user confirmation before execution.

            - `BetaManagedAgentsAutoPolicy object`

              The server evaluates each tool call individually, using the tool, its input, and the session content so far to judge whether the call is safe to execute or high-risk. Safe calls evaluate to allow, and high-risk calls evaluate to deny. A call the server cannot judge evaluates to ask or, for some causes, to deny (for example, when the organization is out of credits or has reached a spend limit).

        - `BetaManagedAgentsGlobToolConfig object`

          Configuration for the `glob` tool.

          - `type: "glob"`

          - `enabled: boolean`

          - `name: "glob"`

          - `permission_policy: BetaManagedAgentsAlwaysAllowPolicy or BetaManagedAgentsAlwaysAskPolicy or BetaManagedAgentsAutoPolicy`

            Permission policy for tool execution.

            - `BetaManagedAgentsAlwaysAllowPolicy object`

              Tool calls are automatically approved without user confirmation.

            - `BetaManagedAgentsAlwaysAskPolicy object`

              Tool calls require user confirmation before execution.

            - `BetaManagedAgentsAutoPolicy object`

              The server evaluates each tool call individually, using the tool, its input, and the session content so far to judge whether the call is safe to execute or high-risk. Safe calls evaluate to allow, and high-risk calls evaluate to deny. A call the server cannot judge evaluates to ask or, for some causes, to deny (for example, when the organization is out of credits or has reached a spend limit).

        - `BetaManagedAgentsGrepToolConfig object`

          Configuration for the `grep` tool.

          - `type: "grep"`

          - `enabled: boolean`

          - `name: "grep"`

          - `permission_policy: BetaManagedAgentsAlwaysAllowPolicy or BetaManagedAgentsAlwaysAskPolicy or BetaManagedAgentsAutoPolicy`

            Permission policy for tool execution.

            - `BetaManagedAgentsAlwaysAllowPolicy object`

              Tool calls are automatically approved without user confirmation.

            - `BetaManagedAgentsAlwaysAskPolicy object`

              Tool calls require user confirmation before execution.

            - `BetaManagedAgentsAutoPolicy object`

              The server evaluates each tool call individually, using the tool, its input, and the session content so far to judge whether the call is safe to execute or high-risk. Safe calls evaluate to allow, and high-risk calls evaluate to deny. A call the server cannot judge evaluates to ask or, for some causes, to deny (for example, when the organization is out of credits or has reached a spend limit).

        - `BetaManagedAgentsWebFetchToolConfig object`

          Configuration for the `web_fetch` tool.

          - `type: "web_fetch"`

          - `enabled: boolean`

          - `name: "web_fetch"`

          - `permission_policy: BetaManagedAgentsAlwaysAllowPolicy or BetaManagedAgentsAlwaysAskPolicy or BetaManagedAgentsAutoPolicy`

            Permission policy for tool execution.

            - `BetaManagedAgentsAlwaysAllowPolicy object`

              Tool calls are automatically approved without user confirmation.

            - `BetaManagedAgentsAlwaysAskPolicy object`

              Tool calls require user confirmation before execution.

            - `BetaManagedAgentsAutoPolicy object`

              The server evaluates each tool call individually, using the tool, its input, and the session content so far to judge whether the call is safe to execute or high-risk. Safe calls evaluate to allow, and high-risk calls evaluate to deny. A call the server cannot judge evaluates to ask or, for some causes, to deny (for example, when the organization is out of credits or has reached a spend limit).

          - `url_sources: BetaManagedAgentsWebFetchURLSources or null`

            Which sources contribute URLs the tool may fetch. Always given in object form. Null when not set, which allows every source.

            - `client_tool_results: BetaManagedAgentsWebFetchURLSourceToolFilter or null`

              Which custom tools' results contribute URLs that may be fetched. Null when not set, which allows every custom tool's results.

              - `BetaManagedAgentsWebFetchURLSourceAll object`

                Every URL from this source may be fetched. This is the default.

                - `type: "all"`

              - `BetaManagedAgentsWebFetchURLSourceNone object`

                This source contributes no URLs that may be fetched.

                - `type: "none"`

              - `BetaManagedAgentsWebFetchURLSourceOnly object`

                Only the named tools' results contribute URLs that may be fetched.

                - `type: "only"`

                - `tools: array of BetaManagedAgentsWebFetchURLSourceToolReference`

                  The tools whose results contribute. Between 1 and 128 entries, each with a unique name. An empty list is rejected; use `none` to exclude every tool's results.

                  - `type: "tool_reference"`

                    Must be "tool_reference".

                  - `name: string`

                    Name of the tool. Matching is exact and case-sensitive.

                    minLength: 1, maxLength: 128

              - `BetaManagedAgentsWebFetchURLSourceExcept object`

                Results from every tool except the named ones contribute URLs that may be fetched.

                - `type: "except"`

                - `tools: array of BetaManagedAgentsWebFetchURLSourceToolReference`

                  The tools whose results do not contribute. Between 1 and 128 entries, each with a unique name. An empty list is rejected; use `all` to include every tool's results.

                  - `type: "tool_reference"`

                    Must be "tool_reference".

                  - `name: string`

                    Name of the tool. Matching is exact and case-sensitive.

                    minLength: 1, maxLength: 128

            - `server_tool_results: BetaManagedAgentsWebFetchURLSourceToolFilter or null`

              Whether results from `web_search`, `web_fetch`, or both contribute URLs that may be fetched. Null when not set, which allows both.

            - `user_input: BetaManagedAgentsWebFetchURLSourceUserInput or null`

              Whether URLs in the text of user messages may be fetched. Null when not set, which allows them.

              - `BetaManagedAgentsWebFetchURLSourceAll object`

                Every URL from this source may be fetched. This is the default.

              - `BetaManagedAgentsWebFetchURLSourceNone object`

                This source contributes no URLs that may be fetched.

          - `allowed_domains: optional array of string`

          - `blocked_domains: optional array of string`

          - `max_content_tokens: optional number or null`

            format: int32

        - `BetaManagedAgentsWebSearchToolConfig object`

          Configuration for the `web_search` tool.

          - `type: "web_search"`

          - `enabled: boolean`

          - `name: "web_search"`

          - `permission_policy: BetaManagedAgentsAlwaysAllowPolicy or BetaManagedAgentsAlwaysAskPolicy or BetaManagedAgentsAutoPolicy`

            Permission policy for tool execution.

            - `BetaManagedAgentsAlwaysAllowPolicy object`

              Tool calls are automatically approved without user confirmation.

            - `BetaManagedAgentsAlwaysAskPolicy object`

              Tool calls require user confirmation before execution.

            - `BetaManagedAgentsAutoPolicy object`

              The server evaluates each tool call individually, using the tool, its input, and the session content so far to judge whether the call is safe to execute or high-risk. Safe calls evaluate to allow, and high-risk calls evaluate to deny. A call the server cannot judge evaluates to ask or, for some causes, to deny (for example, when the organization is out of credits or has reached a spend limit).

          - `allowed_domains: optional array of string`

          - `blocked_domains: optional array of string`

          - `user_location: optional BetaManagedAgentsUserLocation or null`

            Approximate user location for search result localization.

            - `type: "approximate"`

              Location precision. Only "approximate" is supported.

            - `city: optional string or null`

              City name.

              minLength: 1, maxLength: 255

            - `country: optional string or null`

              Two-letter ISO 3166-1 country code, uppercase.

              pattern: ^[A-Z]{2}$

            - `region: optional string or null`

              Region or state name.

              minLength: 1, maxLength: 255

            - `timezone: optional string or null`

              IANA timezone identifier, e.g. "America/Los_Angeles".

              minLength: 1, maxLength: 255

      - `default_config: BetaManagedAgentsAgentToolsetDefaultConfig`

        Resolved default configuration for agent tools.

        - `enabled: boolean`

        - `permission_policy: BetaManagedAgentsAlwaysAllowPolicy or BetaManagedAgentsAlwaysAskPolicy or BetaManagedAgentsAutoPolicy`

          Permission policy for tool execution.

          - `BetaManagedAgentsAlwaysAllowPolicy object`

            Tool calls are automatically approved without user confirmation.

          - `BetaManagedAgentsAlwaysAskPolicy object`

            Tool calls require user confirmation before execution.

          - `BetaManagedAgentsAutoPolicy object`

            The server evaluates each tool call individually, using the tool, its input, and the session content so far to judge whether the call is safe to execute or high-risk. Safe calls evaluate to allow, and high-risk calls evaluate to deny. A call the server cannot judge evaluates to ask or, for some causes, to deny (for example, when the organization is out of credits or has reached a spend limit).

    - `BetaManagedAgentsMCPToolset object`

      - `type: "mcp_toolset"`

      - `configs: array of BetaManagedAgentsMCPToolConfig`

        - `enabled: boolean`

        - `name: string`

        - `permission_policy: BetaManagedAgentsAlwaysAllowPolicy or BetaManagedAgentsAlwaysAskPolicy or BetaManagedAgentsAutoPolicy`

          Permission policy for tool execution.

          - `BetaManagedAgentsAlwaysAllowPolicy object`

            Tool calls are automatically approved without user confirmation.

          - `BetaManagedAgentsAlwaysAskPolicy object`

            Tool calls require user confirmation before execution.

          - `BetaManagedAgentsAutoPolicy object`

            The server evaluates each tool call individually, using the tool, its input, and the session content so far to judge whether the call is safe to execute or high-risk. Safe calls evaluate to allow, and high-risk calls evaluate to deny. A call the server cannot judge evaluates to ask or, for some causes, to deny (for example, when the organization is out of credits or has reached a spend limit).

      - `default_config: BetaManagedAgentsMCPToolsetDefaultConfig`

        Resolved default configuration for all tools from an MCP server.

        - `enabled: boolean`

        - `permission_policy: BetaManagedAgentsAlwaysAllowPolicy or BetaManagedAgentsAlwaysAskPolicy or BetaManagedAgentsAutoPolicy`

          Permission policy for tool execution.

          - `BetaManagedAgentsAlwaysAllowPolicy object`

            Tool calls are automatically approved without user confirmation.

          - `BetaManagedAgentsAlwaysAskPolicy object`

            Tool calls require user confirmation before execution.

          - `BetaManagedAgentsAutoPolicy object`

            The server evaluates each tool call individually, using the tool, its input, and the session content so far to judge whether the call is safe to execute or high-risk. Safe calls evaluate to allow, and high-risk calls evaluate to deny. A call the server cannot judge evaluates to ask or, for some causes, to deny (for example, when the organization is out of credits or has reached a spend limit).

      - `mcp_server_name: string`

    - `BetaManagedAgentsCustomTool object`

      A custom tool as returned in API responses.

      - `type: "custom"`

      - `description: string`

      - `input_schema: BetaManagedAgentsCustomToolInputSchema`

        JSON Schema for custom tool input parameters.

        - `type: "object"`

        - `properties: optional map[unknown] or null`

        - `required: optional array of string or null`

      - `name: string`

      - `permission_policy: optional BetaManagedAgentsAlwaysAllowPolicy or BetaManagedAgentsAlwaysAskPolicy or BetaManagedAgentsAutoPolicy`

        Permission policy for this tool. May be absent when none was set, in which case `always_allow` applies.

        - `BetaManagedAgentsAlwaysAllowPolicy object`

          Tool calls are automatically approved without user confirmation.

        - `BetaManagedAgentsAlwaysAskPolicy object`

          Tool calls require user confirmation before execution.

        - `BetaManagedAgentsAutoPolicy object`

          The server evaluates each tool call individually, using the tool, its input, and the session content so far to judge whether the call is safe to execute or high-risk. Safe calls evaluate to allow, and high-risk calls evaluate to deny. A call the server cannot judge evaluates to ask or, for some causes, to deny (for example, when the organization is out of credits or has reached a spend limit).

  - `updated_at: string`

    A timestamp in RFC 3339 format.

    format: date-time

  - `version: number`

    The agent's current version. Starts at 1 and increments when the agent is modified.

    format: int32
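
Two rules in the `tools` schema can be easier to follow as code: how a `permission_policy` type maps to an outcome, and how a `web_fetch` URL source filter selects tools. The following is a minimal sketch of those rules as described above, not the server's implementation. The function names and the tool name `lookup_docs` are hypothetical.

```bash
# Hypothetical helpers for illustration only; neither is part of the API.

# Print the outcome for a tool call under a permission_policy type.
# An empty argument models a custom tool with no policy, which means always_allow.
describe_policy() {
  case "${1:-always_allow}" in
    always_allow) echo "allow" ;;
    always_ask)   echo "ask" ;;
    auto)         echo "server decides: allow, deny, or ask" ;;
    *)            echo "unknown policy: $1" >&2; return 1 ;;
  esac
}

# Succeed if a tool's results contribute URLs that web_fetch may fetch.
# Usage: tool_contributes_urls TOOL FILTER_TYPE [NAMED_TOOL...]
# Pass an empty FILTER_TYPE to model a null filter, which allows every tool.
tool_contributes_urls() {
  local tool="$1" filter="${2:-all}" listed=no name
  shift 2
  for name in "$@"; do
    # Names are compared exactly, so the match is case-sensitive.
    if [ "$name" = "$tool" ]; then listed=yes; fi
  done
  case "$filter" in
    all)    return 0 ;;
    none)   return 1 ;;
    only)   [ "$listed" = yes ] ;;
    except) [ "$listed" = no ] ;;
    *)      echo "unknown filter: $filter" >&2; return 2 ;;
  esac
}

describe_policy ""  # prints "allow"
# lookup_docs is a hypothetical custom tool name.
tool_contributes_urls Lookup_Docs only lookup_docs || echo "excluded"  # prints "excluded"
```

The `auto` outcome cannot be computed on the client, because it depends on the server's judgment of each call.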

### Example

```bash
curl "https://api.anthropic.com/v1/agents/$AGENT_ID/archive" \
    -X POST \
    -H 'Content-Length: 0' \
    -H 'anthropic-version: 2026-10-21' \
    -H 'anthropic-beta: managed-agents-2026-04-01' \
    -H "Authorization: Bearer $ANTHROPIC_API_KEY"
```
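
In a script, it helps if a failed request produces a non-zero exit status. A minimal sketch that wraps the same request, assuming curl 7.76.0 or later for `--fail-with-body`; the function names are hypothetical.

```bash
# Hypothetical wrapper around the archive request; not part of any SDK or CLI.
archive_agent() {
  # The :? expansions stop with a message if the ID or API key is missing.
  local agent_id="${1:?usage: archive_agent AGENT_ID}"
  # --fail-with-body (assumes curl 7.76.0+) returns an error on HTTP 400 and above.
  curl "https://api.anthropic.com/v1/agents/$agent_id/archive" \
    -X POST \
    --silent --show-error --fail-with-body \
    -H 'Content-Length: 0' \
    -H 'anthropic-version: 2026-10-21' \
    -H 'anthropic-beta: managed-agents-2026-04-01' \
    -H "Authorization: Bearer ${ANTHROPIC_API_KEY:?ANTHROPIC_API_KEY is not set}"
}

# Hypothetical helper: archive several agents, report each failure, and keep going.
archive_all() {
  local id rc=0
  for id in "$@"; do
    archive_agent "$id" > /dev/null || { echo "failed: $id" >&2; rc=1; }
  done
  return "$rc"
}
```

Call it as `archive_agent "$AGENT_ID"`, or pass several IDs to `archive_all`.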

#### Response (200)

```json
{
  "id": "agent_011CZkYpogX7uDKUyvBTophP",
  "archived_at": null,
  "created_at": "2026-03-15T10:00:00Z",
  "description": "A general-purpose starter agent.",
  "execution_identity": {
    "type": "service_account"
  },
  "mcp_servers": [
    {
      "name": "example-mcp",
      "type": "url",
      "url": "https://example-server.modelcontextprotocol.io/sse"
    }
  ],
  "metadata": {
    "foo": "bar"
  },
  "model": {
    "id": "claude-opus-5-5",
    "effort": {
      "type": "low"
    },
    "inference_geo": "inference_geo",
    "speed": "standard"
  },
  "multiagent": null,
  "name": "My First Agent",
  "skills": [
    {
      "skill_id": "xlsx",
      "type": "anthropic",
      "version": "1"
    },
    {
      "skill_id": "skill_011CZkZFNu9hAbo3jZPRgTmx",
      "type": "custom",
      "version": "2"
    }
  ],
  "system": "You are a general-purpose agent that can research, write code, run commands, and use connected tools to complete the user's task end to end.",
  "tools": [
    {
      "configs": [],
      "default_config": {
        "enabled": true,
        "permission_policy": {
          "type": "always_ask"
        }
      },
      "type": "agent_toolset_20260401"
    }
  ],
  "type": "agent",
  "updated_at": "2026-03-15T10:00:00Z",
  "version": 1
}
```
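
The sample response has an empty `configs` array. As a sketch assembled from the schema rather than taken from a real response, a toolset with per-tool entries might look like the following. The tool name `lookup_docs`, the domain, the token limit, and the location values are hypothetical.

```bash
# Illustrative toolset entry built from the schema, not an actual API response.
# Hypothetical values: lookup_docs, example.com, 20000, and the user location.
# web_fetch here accepts URLs from lookup_docs results and from both server tools
# (null), but not from the text of user messages.
toolset=$(cat <<'EOF'
{
  "type": "agent_toolset_20260401",
  "default_config": {
    "enabled": true,
    "permission_policy": { "type": "always_ask" }
  },
  "configs": [
    {
      "type": "web_fetch",
      "name": "web_fetch",
      "enabled": true,
      "permission_policy": { "type": "auto" },
      "url_sources": {
        "client_tool_results": {
          "type": "only",
          "tools": [{ "type": "tool_reference", "name": "lookup_docs" }]
        },
        "server_tool_results": null,
        "user_input": { "type": "none" }
      },
      "allowed_domains": ["example.com"],
      "max_content_tokens": 20000
    },
    {
      "type": "web_search",
      "name": "web_search",
      "enabled": true,
      "permission_policy": { "type": "always_allow" },
      "user_location": {
        "type": "approximate",
        "country": "US",
        "timezone": "America/Los_Angeles"
      }
    }
  ]
}
EOF
)

printf '%s\n' "$toolset"
```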

### Example (Claude Platform on AWS)

```bash
curl "https://aws-external-anthropic.$AWS_REGION.api.aws/v1/agents/$AGENT_ID/archive" \
    -X POST \
    -H 'anthropic-version: 2026-10-21' \
    -H 'anthropic-beta: managed-agents-2026-04-01' \
    --aws-sigv4 "aws:amz:$AWS_REGION:aws-external-anthropic" \
    --user "$AWS_ACCESS_KEY_ID:$AWS_SECRET_ACCESS_KEY" \
    -H "x-amz-security-token: $AWS_SESSION_TOKEN" \
    -H "anthropic-workspace-id: $ANTHROPIC_AWS_WORKSPACE_ID"
```
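
AWS session tokens accompany temporary credentials only, so `AWS_SESSION_TOKEN` may be unset when long-term access keys are in use. A minimal sketch that sends the `x-amz-security-token` header only when a token exists; the function name is hypothetical, and it assumes this endpoint follows standard SigV4 behavior for long-term keys.

```bash
# Hypothetical wrapper; assumes the token header can be omitted for long-term keys.
archive_agent_aws() {
  local agent_id="$1"
  # Reuse the positional parameters to hold optional curl arguments.
  set --
  if [ -n "${AWS_SESSION_TOKEN:-}" ]; then
    set -- -H "x-amz-security-token: $AWS_SESSION_TOKEN"
  fi
  curl "https://aws-external-anthropic.$AWS_REGION.api.aws/v1/agents/$agent_id/archive" \
    -X POST \
    -H 'anthropic-version: 2026-10-21' \
    -H 'anthropic-beta: managed-agents-2026-04-01' \
    --aws-sigv4 "aws:amz:$AWS_REGION:aws-external-anthropic" \
    --user "$AWS_ACCESS_KEY_ID:$AWS_SECRET_ACCESS_KEY" \
    -H "anthropic-workspace-id: $ANTHROPIC_AWS_WORKSPACE_ID" \
    "$@"
}
```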

### Example (Google Cloud, Anthropic managed)

```bash
curl "https://claude.googleapis.com/v1/projects/$ANTHROPIC_GOOGLE_CLOUD_PROJECT/locations/global/workspaces/$ANTHROPIC_GOOGLE_CLOUD_WORKSPACE_ID/invoke/v1/agents/$AGENT_ID/archive" \
    -X POST \
    -H 'Content-Length: 0' \
    -H 'anthropic-version: 2026-10-21' \
    -H 'anthropic-beta: managed-agents-2026-04-01' \
    -H "Authorization: Bearer $(gcloud auth application-default print-access-token)"
```
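
All three examples share the `/v1/agents/$AGENT_ID/archive` path and differ in base URL and authentication. A minimal sketch that builds only the URL; the function names and the platform labels `anthropic`, `aws`, and `gcp` are hypothetical.

```bash
# Hypothetical helper: print the base URL for a platform label (labels are made up here).
agents_base_url() {
  case "$1" in
    anthropic) echo "https://api.anthropic.com" ;;
    aws)       echo "https://aws-external-anthropic.$AWS_REGION.api.aws" ;;
    gcp)       echo "https://claude.googleapis.com/v1/projects/$ANTHROPIC_GOOGLE_CLOUD_PROJECT/locations/global/workspaces/$ANTHROPIC_GOOGLE_CLOUD_WORKSPACE_ID/invoke" ;;
    *)         echo "unknown platform: $1" >&2; return 1 ;;
  esac
}

# Hypothetical helper: append the shared archive path to the base URL.
# Usage: archive_url PLATFORM AGENT_ID
archive_url() {
  local base
  base=$(agents_base_url "$1") || return 1
  printf '%s/v1/agents/%s/archive\n' "$base" "$2"
}

archive_url anthropic agent_011CZkYpogX7uDKUyvBTophP
# prints https://api.anthropic.com/v1/agents/agent_011CZkYpogX7uDKUyvBTophP/archive
```

Authentication still has to be supplied separately for each platform.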

## Domain types

### Beta Managed Agents Advisor

- `BetaManagedAgentsAdvisor object`

  Platform advisor roster entry: a model the session's primary thread may consult mid-turn.

  - `type: "advisor"`

  - `model: string`

    The advisor model ID.
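
An advisor takes a different shape in each `multiagent` variant: it is a roster entry in a `coordinator` configuration, and a dedicated `advisor` member in a `multiagent_20261001` configuration. The sketch below prints both shapes as assembled from the schema. The function names and the agent ID are hypothetical, and `$ADVISOR_MODEL` is a placeholder for a Claude model ID that is permitted as an advisor for the agent's model.

```bash
# Hypothetical helpers that print illustrative multiagent values, not real responses.

# Coordinator form: the advisor sits in the agents roster.
# agent_hypothetical_worker is a made-up agent ID.
coordinator_with_advisor() {
  cat <<EOF
{
  "type": "coordinator",
  "agents": [
    { "type": "agent", "id": "agent_hypothetical_worker", "version": 1 },
    { "type": "advisor", "model": "$1" }
  ]
}
EOF
}

# multiagent_20261001 form: the advisor is its own member, enabled independently.
multiagent_with_advisor() {
  cat <<EOF
{
  "type": "multiagent_20261001",
  "advisor": { "type": "enabled", "model": "$1" },
  "subagents": {
    "type": "enabled",
    "inline_agents": { "type": "disabled" },
    "predefined_agents": [
      { "type": "agent", "id": "agent_hypothetical_worker", "version": 1 }
    ]
  },
  "workflows": { "type": "disabled" }
}
EOF
}

# Set ADVISOR_MODEL to a model ID permitted as an advisor for the agent's model.
coordinator_with_advisor "$ADVISOR_MODEL"
multiagent_with_advisor "$ADVISOR_MODEL"
```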

### Beta Managed Agents Agent

- `BetaManagedAgentsAgent object`

  A Managed Agents `agent`.

  - `type: "agent"`

  - `id: string`

  - `archived_at: string or null`

    When the agent was archived. Null if not archived.

    format: date-time

  - `created_at: string`

    A timestamp in RFC 3339 format.

    format: date-time

  - `description: string or null`

  - `execution_identity: BetaManagedAgentsExecutionIdentity`

    Execution principal for runs of this agent. Always present; `{"type": "service_account"}` when runs carry no customer-named principal.

    - `BetaManagedAgentsAWSRoleExecutionIdentity object`

      An AWS IAM role principal as returned in API responses.

      - `type: "aws_role"`

      - `role_arn: string`

        The IAM role's ARN.

    - `BetaManagedAgentsServiceAccountExecutionIdentity object`

      The Anthropic-managed service account as returned in API responses.

      - `type: "service_account"`

  - `mcp_servers: array of BetaManagedAgentsMCPServerURLDefinition`

    - `type: "url"`

    - `name: string`

    - `url: string`

  - `metadata: map[string]`

  - `model: BetaManagedAgentsModelConfig`

    Model identifier and configuration.

    - `id: BetaManagedAgentsModel`

      The model that powers your agent.

      See [models](https://docs.anthropic.com/en/docs/models-overview) for additional details and options.

      - `"claude-opus-5-6"`

        Powerful intelligence for coding, knowledge work, and long-running agents

      - `"claude-sonnet-5-6"`

        Efficient model for coding and agents

      - `"claude-fable-5-2"`

        Built for the most ambitious work in coding, enterprise workflows, and the sciences

      - `"claude-haiku-5-5"`

        Fastest model for high-volume, real-time tasks

      - `"claude-sonnet-5-5"`

        Efficient model for coding and agents

      - `"claude-opus-5-5"`

        Powerful intelligence for coding, knowledge work, and long-running agents

      - `"claude-fable-5-1"`

        Frontier intelligence for ambitious tasks across coding, scientific discovery, and enterprise workflows

      - `"claude-sonnet-5"`

        Efficient model for coding and agents

      - `"claude-fable-5"`

        Next generation of intelligence for the hardest knowledge work and coding problems

      - `"claude-opus-5"`

        Powerful intelligence for long-running agents and coding

      - `"claude-opus-4-8"`

        Powerful intelligence for long-running agents and coding

      - `"claude-opus-4-7"`

        Powerful intelligence for long-running agents and coding

      - `"claude-opus-4-6"`

        Powerful intelligence for long-running agents and coding

      - `"claude-sonnet-4-6"`

        Best combination of speed and intelligence

      - `"claude-haiku-4-5"`

      - `"claude-haiku-4-5-20251001"`

      - `"claude-opus-4-5"`

        **Deprecated**: Will reach end-of-life on January 22, 2027. Please migrate to `claude-opus-5-5`. Visit https://docs.anthropic.com/en/docs/resources/model-deprecations for more information.

        Powerful intelligence for long-running agents and coding

      - `"claude-opus-4-5-20251101"`

        **Deprecated**: Will reach end-of-life on January 22, 2027. Please migrate to `claude-opus-5-5`. Visit https://docs.anthropic.com/en/docs/resources/model-deprecations for more information.

        Powerful intelligence for long-running agents and coding

      - `string`

    - `effort: optional BetaManagedAgentsEffortLow or BetaManagedAgentsEffortMedium or BetaManagedAgentsEffortHigh or 2 more`

      How hard Claude works on each inference call. One of `low`, `medium`, `high`, `xhigh`, or `max`. Always present; when not supplied, it resolves to the per-model default at save time.

      - `BetaManagedAgentsEffortLow object`

        Low effort. Favors latency over reasoning depth.

        - `type: "low"`

      - `BetaManagedAgentsEffortMedium object`

        Medium effort. Balances latency and reasoning depth.

        - `type: "medium"`

      - `BetaManagedAgentsEffortHigh object`

        High effort. Favors reasoning depth.

        - `type: "high"`

      - `BetaManagedAgentsEffortXHigh object`

        Extra-high effort. Not all models accept this level.

        - `type: "xhigh"`

      - `BetaManagedAgentsEffortMax object`

        Maximum effort. Favors reasoning depth over latency.

        - `type: "max"`

    - `inference_geo: optional string`

      Geographic region for model inference. When unset, requests fall back to the workspace's `default_inference_geo`.

    - `speed: optional "standard" or "fast"`

      Inference speed mode. `fast` provides significantly faster output token generation at premium pricing. Defaults to `standard`. Not all models support `fast`; invalid combinations are rejected at create time.

      - `"standard"`

      - `"fast"`

  - `multiagent: BetaManagedAgentsMultiagent or null`

    Multiagent orchestration configuration. Null when the agent is single-threaded.

    - `BetaManagedAgentsMultiagentCoordinator object`

      Resolved coordinator topology with a concrete agent roster.

      - `type: "coordinator"`

      - `agents: array of BetaManagedAgentsAgentReference or BetaManagedAgentsAdvisor`

        Agents the coordinator may spawn as session threads, each resolved to a specific version.

        - `BetaManagedAgentsAgentReference object`

          A resolved agent reference with a concrete version.

          - `type: "agent"`

          - `id: string`

          - `version: number`

            format: int32

        - `BetaManagedAgentsAdvisor object`

          Platform advisor roster entry: a model the session's primary thread may consult mid-turn.

          - `type: "advisor"`

          - `model: string`

            The advisor model ID.

    - `BetaManagedAgentsMultiagent20261001 object`

      Resolved multiagent configuration with three members (`advisor`, `subagents`, and `workflows`), each enabled or disabled independently.

      - `type: "multiagent_20261001"`

      - `advisor: BetaManagedAgentsMultiagentAdvisor`

        Whether the session's primary thread can consult an advisor model.

        - `BetaManagedAgentsMultiagentAdvisorEnabled object`

          The session's primary thread can consult `model` mid-turn.

          - `type: "enabled"`

          - `model: string`

            The advisor model ID.

        - `BetaManagedAgentsMultiagentAdvisorDisabled object`

          The agent has no advisor.

          - `type: "disabled"`

      - `subagents: BetaManagedAgentsMultiagentSubagents`

        Whether the agent can spawn session threads.

        - `BetaManagedAgentsMultiagentSubagentsEnabled object`

          The agent can spawn session threads.

          - `type: "enabled"`

          - `inline_agents: BetaManagedAgentsMultiagentInlineAgents`

            Whether the agent can define inline (unsaved) agents when it spawns session threads.

            - `BetaManagedAgentsMultiagentInlineAgentsEnabled object`

              The agent can define inline agents.

              - `type: "enabled"`

            - `BetaManagedAgentsMultiagentInlineAgentsDisabled object`

              The agent cannot define inline agents.

              - `type: "disabled"`

          - `predefined_agents: array of BetaManagedAgentsAgentReference`

            Saved agents that this agent can spawn as session threads, each resolved to a specific version.

            - `type: "agent"`

            - `id: string`

            - `version: number`

              format: int32

        - `BetaManagedAgentsMultiagentSubagentsDisabled object`

          The agent cannot spawn session threads.

          - `type: "disabled"`

      - `workflows: BetaManagedAgentsMultiagentWorkflows`

        Whether the agent can start workflow runs.

        - `BetaManagedAgentsMultiagentWorkflowsEnabled object`

          The agent can start workflow runs.

          - `type: "enabled"`

          - `inline_agents: BetaManagedAgentsMultiagentInlineAgents`

            Whether a run's plan can define inline (unsaved) agents.

          - `predefined_agents: array of BetaManagedAgentsAgentReference`

            Saved agents that a run's plan can use, each resolved to a specific version.

            - `type: "agent"`

            - `id: string`

            - `version: number`

              format: int32

        - `BetaManagedAgentsMultiagentWorkflowsDisabled object`

          The agent cannot start workflow runs.

          - `type: "disabled"`

  - `name: string`

  - `skills: array of BetaManagedAgentsAnthropicSkill or BetaManagedAgentsCustomSkill`

    - `BetaManagedAgentsAnthropicSkill object`

      A resolved Anthropic-managed skill.

      - `type: "anthropic"`

      - `skill_id: string`

      - `version: string`

    - `BetaManagedAgentsCustomSkill object`

      A resolved user-created custom skill.

      - `type: "custom"`

      - `skill_id: string`

      - `version: string`

  - `system: string or null`

  - `tools: array of BetaManagedAgentsAgentToolset20260401 or BetaManagedAgentsMCPToolset or BetaManagedAgentsCustomTool`

    - `BetaManagedAgentsAgentToolset20260401 object`

      - `type: "agent_toolset_20260401"`

      - `configs: array of BetaManagedAgentsAgentToolConfig`

        - `BetaManagedAgentsBashToolConfig object`

          Configuration for the bash tool.

          - `type: "bash"`

          - `enabled: boolean`

          - `name: "bash"`

          - `permission_policy: BetaManagedAgentsAlwaysAllowPolicy or BetaManagedAgentsAlwaysAskPolicy or BetaManagedAgentsAutoPolicy`

            Permission policy for tool execution.

            - `BetaManagedAgentsAlwaysAllowPolicy object`

              Tool calls are automatically approved without user confirmation.

              - `type: "always_allow"`

            - `BetaManagedAgentsAlwaysAskPolicy object`

              Tool calls require user confirmation before execution.

              - `type: "always_ask"`

            - `BetaManagedAgentsAutoPolicy object`

              The server evaluates each tool call individually. Using the tool, its input, and the session content so far, it judges whether the call is safe to execute or high-risk, then allows safe calls and denies high-risk ones. If the server cannot reach a judgment, the call evaluates to ask, or in some cases to deny (for example, when the organization is out of credits or has reached a spend limit).

              - `type: "auto"`

        - `BetaManagedAgentsEditToolConfig object`

          Configuration for the edit tool.

          - `type: "edit"`

          - `enabled: boolean`

          - `name: "edit"`

          - `permission_policy: BetaManagedAgentsAlwaysAllowPolicy or BetaManagedAgentsAlwaysAskPolicy or BetaManagedAgentsAutoPolicy`

            Permission policy for tool execution.

            - `BetaManagedAgentsAlwaysAllowPolicy object`

              Tool calls are automatically approved without user confirmation.

            - `BetaManagedAgentsAlwaysAskPolicy object`

              Tool calls require user confirmation before execution.

            - `BetaManagedAgentsAutoPolicy object`

              The server evaluates each tool call individually. Using the tool, its input, and the session content so far, it judges whether the call is safe to execute or high-risk, then allows safe calls and denies high-risk ones. If the server cannot reach a judgment, the call evaluates to ask, or in some cases to deny (for example, when the organization is out of credits or has reached a spend limit).

        - `BetaManagedAgentsReadToolConfig object`

          Configuration for the read tool.

          - `type: "read"`

          - `enabled: boolean`

          - `name: "read"`

          - `permission_policy: BetaManagedAgentsAlwaysAllowPolicy or BetaManagedAgentsAlwaysAskPolicy or BetaManagedAgentsAutoPolicy`

            Permission policy for tool execution.

            - `BetaManagedAgentsAlwaysAllowPolicy object`

              Tool calls are automatically approved without user confirmation.

            - `BetaManagedAgentsAlwaysAskPolicy object`

              Tool calls require user confirmation before execution.

            - `BetaManagedAgentsAutoPolicy object`

              The server evaluates each tool call individually. Using the tool, its input, and the session content so far, it judges whether the call is safe to execute or high-risk, then allows safe calls and denies high-risk ones. If the server cannot reach a judgment, the call evaluates to ask, or in some cases to deny (for example, when the organization is out of credits or has reached a spend limit).

        - `BetaManagedAgentsWriteToolConfig object`

          Configuration for the write tool.

          - `type: "write"`

          - `enabled: boolean`

          - `name: "write"`

          - `permission_policy: BetaManagedAgentsAlwaysAllowPolicy or BetaManagedAgentsAlwaysAskPolicy or BetaManagedAgentsAutoPolicy`

            Permission policy for tool execution.

            - `BetaManagedAgentsAlwaysAllowPolicy object`

              Tool calls are automatically approved without user confirmation.

            - `BetaManagedAgentsAlwaysAskPolicy object`

              Tool calls require user confirmation before execution.

            - `BetaManagedAgentsAutoPolicy object`

              The server evaluates each tool call individually. Using the tool, its input, and the session content so far, it judges whether the call is safe to execute or high-risk, then allows safe calls and denies high-risk ones. If the server cannot reach a judgment, the call evaluates to ask, or in some cases to deny (for example, when the organization is out of credits or has reached a spend limit).

        - `BetaManagedAgentsGlobToolConfig object`

          Configuration for the glob tool.

          - `type: "glob"`

          - `enabled: boolean`

          - `name: "glob"`

          - `permission_policy: BetaManagedAgentsAlwaysAllowPolicy or BetaManagedAgentsAlwaysAskPolicy or BetaManagedAgentsAutoPolicy`

            Permission policy for tool execution.

            - `BetaManagedAgentsAlwaysAllowPolicy object`

              Tool calls are automatically approved without user confirmation.

            - `BetaManagedAgentsAlwaysAskPolicy object`

              Tool calls require user confirmation before execution.

            - `BetaManagedAgentsAutoPolicy object`

              The server evaluates each tool call individually. Using the tool, its input, and the session content so far, it judges whether the call is safe to execute or high-risk, then allows safe calls and denies high-risk ones. If the server cannot reach a judgment, the call evaluates to ask, or in some cases to deny (for example, when the organization is out of credits or has reached a spend limit).

        - `BetaManagedAgentsGrepToolConfig object`

          Configuration for the grep tool.

          - `type: "grep"`

          - `enabled: boolean`

          - `name: "grep"`

          - `permission_policy: BetaManagedAgentsAlwaysAllowPolicy or BetaManagedAgentsAlwaysAskPolicy or BetaManagedAgentsAutoPolicy`

            Permission policy for tool execution.

            - `BetaManagedAgentsAlwaysAllowPolicy object`

              Tool calls are automatically approved without user confirmation.

            - `BetaManagedAgentsAlwaysAskPolicy object`

              Tool calls require user confirmation before execution.

            - `BetaManagedAgentsAutoPolicy object`

              The server evaluates each tool call individually. Using the tool, its input, and the session content so far, it judges whether the call is safe to execute or high-risk, then allows safe calls and denies high-risk ones. If the server cannot reach a judgment, the call evaluates to ask, or in some cases to deny (for example, when the organization is out of credits or has reached a spend limit).

        - `BetaManagedAgentsWebFetchToolConfig object`

          Configuration for the web_fetch tool.

          - `type: "web_fetch"`

          - `enabled: boolean`

          - `name: "web_fetch"`

          - `permission_policy: BetaManagedAgentsAlwaysAllowPolicy or BetaManagedAgentsAlwaysAskPolicy or BetaManagedAgentsAutoPolicy`

            Permission policy for tool execution.

            - `BetaManagedAgentsAlwaysAllowPolicy object`

              Tool calls are automatically approved without user confirmation.

            - `BetaManagedAgentsAlwaysAskPolicy object`

              Tool calls require user confirmation before execution.

            - `BetaManagedAgentsAutoPolicy object`

              The server evaluates each tool call individually. Using the tool, its input, and the session content so far, it judges whether the call is safe to execute or high-risk, then allows safe calls and denies high-risk ones. If the server cannot reach a judgment, the call evaluates to ask, or in some cases to deny (for example, when the organization is out of credits or has reached a spend limit).

          - `url_sources: BetaManagedAgentsWebFetchURLSources or null`

            Which sources contribute URLs the tool may fetch, always in the object form. Null when not set, which allows every source.

            - `client_tool_results: BetaManagedAgentsWebFetchURLSourceToolFilter or null`

              Which custom tools' results contribute URLs that may be fetched. Null when not set, which allows every custom tool's results.

              - `BetaManagedAgentsWebFetchURLSourceAll object`

                Every URL from this source may be fetched. This is the default.

                - `type: "all"`

              - `BetaManagedAgentsWebFetchURLSourceNone object`

                This source contributes no URLs that may be fetched.

                - `type: "none"`

              - `BetaManagedAgentsWebFetchURLSourceOnly object`

                Only the named tools' results contribute URLs that may be fetched.

                - `type: "only"`

                - `tools: array of BetaManagedAgentsWebFetchURLSourceToolReference`

                  The tools whose results contribute. Must contain between 1 and 128 entries with unique names. An empty list is rejected; use "none" to block every tool's results.

                  - `type: "tool_reference"`

                    Must be "tool_reference".

                  - `name: string`

                    Name of the tool. Matching is exact and case-sensitive.

                    minLength: 1, maxLength: 128

              - `BetaManagedAgentsWebFetchURLSourceExcept object`

                Every tool's results contribute URLs that may be fetched, except the named tools' results.

                - `type: "except"`

                - `tools: array of BetaManagedAgentsWebFetchURLSourceToolReference`

                  The tools whose results do not contribute. Must contain between 1 and 128 entries with unique names. An empty list is rejected; use "all" to include every tool's results.

                  - `type: "tool_reference"`

                    Must be "tool_reference".

                  - `name: string`

                    Name of the tool. Matching is exact and case-sensitive.

                    minLength: 1, maxLength: 128

            - `server_tool_results: BetaManagedAgentsWebFetchURLSourceToolFilter or null`

              Which of the web_search and web_fetch tools' results contribute URLs that may be fetched. Null when not set, which allows both.

            - `user_input: BetaManagedAgentsWebFetchURLSourceUserInput or null`

              Whether URLs in the text of user messages may be fetched. Null when not set, which allows them.

              - `BetaManagedAgentsWebFetchURLSourceAll object`

                Every URL from this source may be fetched. This is the default.

              - `BetaManagedAgentsWebFetchURLSourceNone object`

                This source contributes no URLs that may be fetched.

          - `allowed_domains: optional array of string`

          - `blocked_domains: optional array of string`

          - `max_content_tokens: optional number or null`

            format: int32

        - `BetaManagedAgentsWebSearchToolConfig object`

          Configuration for the web_search tool.

          - `type: "web_search"`

          - `enabled: boolean`

          - `name: "web_search"`

          - `permission_policy: BetaManagedAgentsAlwaysAllowPolicy or BetaManagedAgentsAlwaysAskPolicy or BetaManagedAgentsAutoPolicy`

            Permission policy for tool execution.

            - `BetaManagedAgentsAlwaysAllowPolicy object`

              Tool calls are automatically approved without user confirmation.

            - `BetaManagedAgentsAlwaysAskPolicy object`

              Tool calls require user confirmation before execution.

            - `BetaManagedAgentsAutoPolicy object`

              The server evaluates each tool call individually. Using the tool, its input, and the session content so far, it judges whether the call is safe to execute or high-risk, then allows safe calls and denies high-risk ones. If the server cannot reach a judgment, the call evaluates to ask, or in some cases to deny (for example, when the organization is out of credits or has reached a spend limit).

          - `allowed_domains: optional array of string`

          - `blocked_domains: optional array of string`

          - `user_location: optional BetaManagedAgentsUserLocation or null`

            Approximate user location for search result localization.

            - `type: "approximate"`

              Location precision. Only "approximate" is supported.

            - `city: optional string or null`

              City name.

              minLength: 1, maxLength: 255

            - `country: optional string or null`

              Two-letter ISO 3166-1 country code, uppercase.

              pattern: ^[A-Z]{2}$

            - `region: optional string or null`

              Region or state name.

              minLength: 1, maxLength: 255

            - `timezone: optional string or null`

              IANA timezone identifier, e.g. "America/Los_Angeles".

              minLength: 1, maxLength: 255

      - `default_config: BetaManagedAgentsAgentToolsetDefaultConfig`

        Resolved default configuration for agent tools.

        - `enabled: boolean`

        - `permission_policy: BetaManagedAgentsAlwaysAllowPolicy or BetaManagedAgentsAlwaysAskPolicy or BetaManagedAgentsAutoPolicy`

          Permission policy for tool execution.

          - `BetaManagedAgentsAlwaysAllowPolicy object`

            Tool calls are automatically approved without user confirmation.

          - `BetaManagedAgentsAlwaysAskPolicy object`

            Tool calls require user confirmation before execution.

          - `BetaManagedAgentsAutoPolicy object`

            The server evaluates each tool call individually. Using the tool, its input, and the session content so far, it judges whether the call is safe to execute or high-risk, then allows safe calls and denies high-risk ones. If the server cannot reach a judgment, the call evaluates to ask, or in some cases to deny (for example, when the organization is out of credits or has reached a spend limit).

    - `BetaManagedAgentsMCPToolset object`

      - `type: "mcp_toolset"`

      - `configs: array of BetaManagedAgentsMCPToolConfig`

        - `enabled: boolean`

        - `name: string`

        - `permission_policy: BetaManagedAgentsAlwaysAllowPolicy or BetaManagedAgentsAlwaysAskPolicy or BetaManagedAgentsAutoPolicy`

          Permission policy for tool execution.

          - `BetaManagedAgentsAlwaysAllowPolicy object`

            Tool calls are automatically approved without user confirmation.

          - `BetaManagedAgentsAlwaysAskPolicy object`

            Tool calls require user confirmation before execution.

          - `BetaManagedAgentsAutoPolicy object`

            The server evaluates each tool call individually. Using the tool, its input, and the session content so far, it judges whether the call is safe to execute or high-risk, then allows safe calls and denies high-risk ones. If the server cannot reach a judgment, the call evaluates to ask, or in some cases to deny (for example, when the organization is out of credits or has reached a spend limit).

      - `default_config: BetaManagedAgentsMCPToolsetDefaultConfig`

        Resolved default configuration for all tools from an MCP server.

        - `enabled: boolean`

        - `permission_policy: BetaManagedAgentsAlwaysAllowPolicy or BetaManagedAgentsAlwaysAskPolicy or BetaManagedAgentsAutoPolicy`

          Permission policy for tool execution.

          - `BetaManagedAgentsAlwaysAllowPolicy object`

            Tool calls are automatically approved without user confirmation.

          - `BetaManagedAgentsAlwaysAskPolicy object`

            Tool calls require user confirmation before execution.

          - `BetaManagedAgentsAutoPolicy object`

            The server evaluates each tool call individually. Using the tool, its input, and the session content so far, it judges whether the call is safe to execute or high-risk, then allows safe calls and denies high-risk ones. If the server cannot reach a judgment, the call evaluates to ask, or in some cases to deny (for example, when the organization is out of credits or has reached a spend limit).

      - `mcp_server_name: string`

    - `BetaManagedAgentsCustomTool object`

      A custom tool as returned in API responses.

      - `type: "custom"`

      - `description: string`

      - `input_schema: BetaManagedAgentsCustomToolInputSchema`

        JSON Schema for custom tool input parameters.

        - `type: "object"`

        - `properties: optional map[unknown] or null`

        - `required: optional array of string or null`

      - `name: string`

      - `permission_policy: optional BetaManagedAgentsAlwaysAllowPolicy or BetaManagedAgentsAlwaysAskPolicy or BetaManagedAgentsAutoPolicy`

        Permission policy for this tool. May be absent if no policy was set, in which case `always_allow` applies.

        - `BetaManagedAgentsAlwaysAllowPolicy object`

          Tool calls are automatically approved without user confirmation.

        - `BetaManagedAgentsAlwaysAskPolicy object`

          Tool calls require user confirmation before execution.

        - `BetaManagedAgentsAutoPolicy object`

          The server evaluates each tool call individually. Using the tool, its input, and the session content so far, it judges whether the call is safe to execute or high-risk, then allows safe calls and denies high-risk ones. If the server cannot reach a judgment, the call evaluates to ask, or in some cases to deny (for example, when the organization is out of credits or has reached a spend limit).

  - `updated_at: string`

    A timestamp in RFC 3339 format.

    format: date-time

  - `version: number`

    The agent's current version. Starts at 1 and increments when the agent is modified.

    format: int32
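
The agent fields above use `type` as a discriminator, so a client has to check it before reading variant-specific fields. The following is a minimal sketch of reading a `multiagent_20261001` object and a custom tool's `permission_policy` from already-parsed JSON. The helper names and all sample values (model, agent ID, tool name) are hypothetical placeholders, not part of the API.

```python
from typing import Any, Optional


def describe_member(member: dict[str, Any]) -> Optional[dict[str, Any]]:
    """Hypothetical helper: summarize `subagents` or `workflows`, which share a shape."""
    if member["type"] == "disabled":
        return None  # Disabled variants carry only `type`.
    return {
        "inline_agents": member["inline_agents"]["type"] == "enabled",
        "predefined": [(a["id"], a["version"]) for a in member["predefined_agents"]],
    }


def summarize_multiagent(config: dict[str, Any]) -> dict[str, Any]:
    """Hypothetical helper: flatten a `multiagent_20261001` object."""
    if config["type"] != "multiagent_20261001":
        raise ValueError(f"unexpected multiagent type: {config['type']}")
    advisor = config["advisor"]
    return {
        # `model` is present only on the enabled advisor variant.
        "advisor_model": advisor["model"] if advisor["type"] == "enabled" else None,
        "subagents": describe_member(config["subagents"]),
        "workflows": describe_member(config["workflows"]),
    }


def custom_tool_policy(tool: dict[str, Any]) -> str:
    """Hypothetical helper: an absent policy on a custom tool means always_allow."""
    policy = tool.get("permission_policy")
    return policy["type"] if policy else "always_allow"


# Placeholder values for illustration only.
multiagent = {
    "type": "multiagent_20261001",
    "advisor": {"type": "enabled", "model": "example-advisor-model"},
    "subagents": {
        "type": "enabled",
        "inline_agents": {"type": "disabled"},
        "predefined_agents": [{"type": "agent", "id": "example-agent-id", "version": 3}],
    },
    "workflows": {"type": "disabled"},
}
custom_tool = {
    "type": "custom",
    "name": "lookup_order",
    "description": "Look up an order by its number.",
    "input_schema": {
        "type": "object",
        "properties": {"order_number": {"type": "string"}},
        "required": ["order_number"],
    },
}

print(summarize_multiagent(multiagent))
print(custom_tool_policy(custom_tool))  # always_allow
```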

### Beta Managed Agents Agent Reference

- `BetaManagedAgentsAgentReference object`

  A resolved agent reference with a concrete version.

  - `type: "agent"`

  - `id: string`

  - `version: number`

    format: int32
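
A client that stores references may want to parse them into a typed value so the ID and version stay together. This is a minimal sketch, assuming reference versions follow the agent's own versioning (starting at 1) and fit the declared `int32` format; the `AgentReference` class and the sample ID are hypothetical.

```python
from dataclasses import dataclass
from typing import Any

INT32_MAX = 2**31 - 1


@dataclass(frozen=True)
class AgentReference:
    """Hypothetical client-side type for BetaManagedAgentsAgentReference."""

    id: str
    version: int

    @classmethod
    def from_json(cls, data: dict[str, Any]) -> "AgentReference":
        if data.get("type") != "agent":
            raise ValueError("expected type 'agent'")
        version = data["version"]
        # bool is a subclass of int in Python, so reject it explicitly.
        if isinstance(version, bool) or not isinstance(version, int):
            raise ValueError("version must be an integer")
        # Assumption: versions start at 1, as they do on the agent object.
        if not 1 <= version <= INT32_MAX:
            raise ValueError("version is out of range")
        return cls(id=data["id"], version=version)


# Placeholder ID for illustration only.
ref = AgentReference.from_json({"type": "agent", "id": "example-agent-id", "version": 2})
print(ref)
```

Because the dataclass is frozen, references are hashable and can be used as dictionary keys, so two versions of the same agent stay distinct.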

### Beta Managed Agents Agent Tool Config

- `BetaManagedAgentsAgentToolConfig = BetaManagedAgentsBashToolConfig or BetaManagedAgentsEditToolConfig or BetaManagedAgentsReadToolConfig or 5 more`

  Configuration for a specific agent tool.

  - `BetaManagedAgentsBashToolConfig object`

    Configuration for the bash tool.

    - `type: "bash"`

    - `enabled: boolean`

    - `name: "bash"`

    - `permission_policy: BetaManagedAgentsAlwaysAllowPolicy or BetaManagedAgentsAlwaysAskPolicy or BetaManagedAgentsAutoPolicy`

      Permission policy for tool execution.

      - `BetaManagedAgentsAlwaysAllowPolicy object`

        Tool calls are automatically approved without user confirmation.

        - `type: "always_allow"`

      - `BetaManagedAgentsAlwaysAskPolicy object`

        Tool calls require user confirmation before execution.

        - `type: "always_ask"`

      - `BetaManagedAgentsAutoPolicy object`

        The server evaluates each tool call individually. Using the tool, its input, and the session content so far, it judges whether the call is safe to execute or high-risk, then allows safe calls and denies high-risk ones. If the server cannot reach a judgment, the call evaluates to ask, or in some cases to deny (for example, when the organization is out of credits or has reached a spend limit).

        - `type: "auto"`

  - `BetaManagedAgentsEditToolConfig object`

    Configuration for the edit tool.

    - `type: "edit"`

    - `enabled: boolean`

    - `name: "edit"`

    - `permission_policy: BetaManagedAgentsAlwaysAllowPolicy or BetaManagedAgentsAlwaysAskPolicy or BetaManagedAgentsAutoPolicy`

      Permission policy for tool execution.

      - `BetaManagedAgentsAlwaysAllowPolicy object`

        Tool calls are automatically approved without user confirmation.

      - `BetaManagedAgentsAlwaysAskPolicy object`

        Tool calls require user confirmation before execution.

      - `BetaManagedAgentsAutoPolicy object`

        The server evaluates each tool call individually. Using the tool, its input, and the session content so far, it judges whether the call is safe to execute or high-risk, then allows safe calls and denies high-risk ones. If the server cannot reach a judgment, the call evaluates to ask, or in some cases to deny (for example, when the organization is out of credits or has reached a spend limit).

  - `BetaManagedAgentsReadToolConfig object`

    Configuration for the read tool.

    - `type: "read"`

    - `enabled: boolean`

    - `name: "read"`

    - `permission_policy: BetaManagedAgentsAlwaysAllowPolicy or BetaManagedAgentsAlwaysAskPolicy or BetaManagedAgentsAutoPolicy`

      Permission policy for tool execution.

      - `BetaManagedAgentsAlwaysAllowPolicy object`

        Tool calls are automatically approved without user confirmation.

      - `BetaManagedAgentsAlwaysAskPolicy object`

        Tool calls require user confirmation before execution.

      - `BetaManagedAgentsAutoPolicy object`

        The server evaluates each tool call individually. Using the tool, its input, and the session content so far, it judges whether the call is safe to execute or high-risk, then allows safe calls and denies high-risk ones. If the server cannot reach a judgment, the call evaluates to ask, or in some cases to deny (for example, when the organization is out of credits or has reached a spend limit).

  - `BetaManagedAgentsWriteToolConfig object`

    Configuration for the write tool.

    - `type: "write"`

    - `enabled: boolean`

    - `name: "write"`

    - `permission_policy: BetaManagedAgentsAlwaysAllowPolicy or BetaManagedAgentsAlwaysAskPolicy or BetaManagedAgentsAutoPolicy`

      Permission policy for tool execution.

      - `BetaManagedAgentsAlwaysAllowPolicy object`

        Tool calls are automatically approved without user confirmation.

      - `BetaManagedAgentsAlwaysAskPolicy object`

        Tool calls require user confirmation before execution.

      - `BetaManagedAgentsAutoPolicy object`

        The server evaluates each tool call individually. Using the tool, its input, and the session content so far, it judges whether the call is safe to execute or high-risk, then allows safe calls and denies high-risk ones. If the server cannot reach a judgment, the call evaluates to ask, or in some cases to deny (for example, when the organization is out of credits or has reached a spend limit).

  - `BetaManagedAgentsGlobToolConfig object`

    Configuration for the glob tool.

    - `type: "glob"`

    - `enabled: boolean`

    - `name: "glob"`

    - `permission_policy: BetaManagedAgentsAlwaysAllowPolicy or BetaManagedAgentsAlwaysAskPolicy or BetaManagedAgentsAutoPolicy`

      Permission policy for tool execution.

      - `BetaManagedAgentsAlwaysAllowPolicy object`

        Tool calls are automatically approved without user confirmation.

      - `BetaManagedAgentsAlwaysAskPolicy object`

        Tool calls require user confirmation before execution.

      - `BetaManagedAgentsAutoPolicy object`

        The server evaluates each tool call individually. Using the tool, its input, and the session content so far, it judges whether the call is safe to execute or high-risk, then allows safe calls and denies high-risk ones. If the server cannot reach a judgment, the call evaluates to ask, or in some cases to deny (for example, when the organization is out of credits or has reached a spend limit).

  - `BetaManagedAgentsGrepToolConfig object`

    Configuration for the grep tool.

    - `type: "grep"`

    - `enabled: boolean`

    - `name: "grep"`

    - `permission_policy: BetaManagedAgentsAlwaysAllowPolicy or BetaManagedAgentsAlwaysAskPolicy or BetaManagedAgentsAutoPolicy`

      Permission policy for tool execution.

      - `BetaManagedAgentsAlwaysAllowPolicy object`

        Tool calls are automatically approved without user confirmation.

      - `BetaManagedAgentsAlwaysAskPolicy object`

        Tool calls require user confirmation before execution.

      - `BetaManagedAgentsAutoPolicy object`

        The server evaluates each tool call individually. Using the tool, its input, and the session content so far, it judges whether the call is safe to execute or high-risk, then allows safe calls and denies high-risk ones. If the server cannot reach a judgment, the call evaluates to ask, or in some cases to deny (for example, when the organization is out of credits or has reached a spend limit).

  - `BetaManagedAgentsWebFetchToolConfig object`

    Configuration for the web_fetch tool.

    - `type: "web_fetch"`

    - `enabled: boolean`

    - `name: "web_fetch"`

    - `permission_policy: BetaManagedAgentsAlwaysAllowPolicy or BetaManagedAgentsAlwaysAskPolicy or BetaManagedAgentsAutoPolicy`

      Permission policy for tool execution.

      - `BetaManagedAgentsAlwaysAllowPolicy object`

        Tool calls are automatically approved without user confirmation.

      - `BetaManagedAgentsAlwaysAskPolicy object`

        Tool calls require user confirmation before execution.

      - `BetaManagedAgentsAutoPolicy object`

        The server evaluates each tool call individually. Using the tool, its input, and the session content so far, it judges whether the call is safe to execute or high-risk, then allows safe calls and denies high-risk ones. If the server cannot reach a judgment, the call evaluates to ask, or in some cases to deny (for example, when the organization is out of credits or has reached a spend limit).

    - `url_sources: BetaManagedAgentsWebFetchURLSources or null`

      Which sources contribute URLs the tool may fetch, always in the object form. Null when not set, which allows every source.

      - `client_tool_results: BetaManagedAgentsWebFetchURLSourceToolFilter or null`

        Which custom tools' results contribute URLs that may be fetched. Null when not set, which allows every custom tool's results.

        - `BetaManagedAgentsWebFetchURLSourceAll object`

          Every URL from this source may be fetched. This is the default.

          - `type: "all"`

        - `BetaManagedAgentsWebFetchURLSourceNone object`

          This source contributes no URLs that may be fetched.

          - `type: "none"`

        - `BetaManagedAgentsWebFetchURLSourceOnly object`

          Only the named tools' results contribute URLs that may be fetched.

          - `type: "only"`

          - `tools: array of BetaManagedAgentsWebFetchURLSourceToolReference`

            The tools whose results contribute. Must contain between 1 and 128 entries with unique names. An empty list is rejected; use "none" to block every tool's results.

            - `type: "tool_reference"`

              Must be "tool_reference".

            - `name: string`

              Name of the tool. Matching is exact and case-sensitive.

              minLength: 1, maxLength: 128

        - `BetaManagedAgentsWebFetchURLSourceExcept object`

          Every tool's results contribute URLs that may be fetched, except the named tools' results.

          - `type: "except"`

          - `tools: array of BetaManagedAgentsWebFetchURLSourceToolReference`

            The tools whose results do not contribute. Must contain between 1 and 128 entries with unique names. An empty list is rejected; use "all" to include every tool's results.

            - `type: "tool_reference"`

              Must be "tool_reference".

            - `name: string`

              Name of the tool. Matching is exact and case-sensitive.

              minLength: 1, maxLength: 128

      - `server_tool_results: BetaManagedAgentsWebFetchURLSourceToolFilter or null`

        Which of the web_search and web_fetch tools' results contribute URLs that may be fetched. Null when not set, which allows both.

      - `user_input: BetaManagedAgentsWebFetchURLSourceUserInput or null`

        Whether URLs in the text of user messages may be fetched. Null when not set, which allows them.

        - `BetaManagedAgentsWebFetchURLSourceAll object`

          Every URL from this source may be fetched. This is the default.

        - `BetaManagedAgentsWebFetchURLSourceNone object`

          This source contributes no URLs that may be fetched.

    - `allowed_domains: optional array of string`

    - `blocked_domains: optional array of string`

    - `max_content_tokens: optional number or null`

      format: int32

  - `BetaManagedAgentsWebSearchToolConfig object`

    Configuration for the web_search tool.

    - `type: "web_search"`

    - `enabled: boolean`

    - `name: "web_search"`

    - `permission_policy: BetaManagedAgentsAlwaysAllowPolicy or BetaManagedAgentsAlwaysAskPolicy or BetaManagedAgentsAutoPolicy`

      Permission policy for tool execution.

      - `BetaManagedAgentsAlwaysAllowPolicy object`

        Tool calls are automatically approved without user confirmation.

      - `BetaManagedAgentsAlwaysAskPolicy object`

        Tool calls require user confirmation before execution.

      - `BetaManagedAgentsAutoPolicy object`

        The server evaluates each tool call individually. Using the tool, its input, and the session content so far, it judges whether the call is safe to execute or high-risk, then allows safe calls and denies high-risk ones. If the server cannot reach a judgment, the call evaluates to ask, or in some cases to deny (for example, when the organization is out of credits or has reached a spend limit).

    - `allowed_domains: optional array of string`

    - `blocked_domains: optional array of string`

    - `user_location: optional BetaManagedAgentsUserLocation or null`

      Approximate user location for search result localization.

      - `type: "approximate"`

        Location precision. Only "approximate" is supported.

      - `city: optional string or null`

        City name.

        minLength: 1, maxLength: 255

      - `country: optional string or null`

        Two-letter ISO 3166-1 country code, uppercase.

        pattern: ^[A-Z]{2}$

      - `region: optional string or null`

        Region or state name.

        minLength: 1, maxLength: 255

      - `timezone: optional string or null`

        IANA timezone identifier, e.g. "America/Los_Angeles".

        minLength: 1, maxLength: 255
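
The `user_location` constraints above can be checked locally. This is a minimal sketch, not part of the API: `check_user_location` is a hypothetical helper, the sample values are illustrative, and it assumes the length limits count characters the way Python's `len` does.

```python
import re


def check_user_location(loc: dict) -> list[str]:
    """Hypothetical helper: return the constraint violations in a user_location."""
    problems = []
    if loc.get("type") != "approximate":
        problems.append('type must be "approximate"')

    # country is optional and nullable; when set, it must match ^[A-Z]{2}$.
    country = loc.get("country")
    if country is not None and not re.fullmatch(r"[A-Z]{2}", country):
        problems.append("country must be two uppercase letters")

    # Assumption: minLength and maxLength count characters as len() does.
    for field in ("city", "region", "timezone"):
        value = loc.get(field)
        if value is not None and not 1 <= len(value) <= 255:
            problems.append(f"{field} must be 1 to 255 characters")
    return problems


# Illustrative values only.
location = {
    "type": "approximate",
    "city": "San Francisco",
    "region": "California",
    "country": "US",
    "timezone": "America/Los_Angeles",
}
print(check_user_location(location))  # []
print(check_user_location({"type": "approximate", "country": "us"}))
# ['country must be two uppercase letters']
```

The sketch checks only the listed pattern and lengths. It does not confirm that the country code or timezone identifier actually exists.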

### Beta Managed Agents Agent Tool Config Params

- `BetaManagedAgentsAgentToolConfigParams = BetaManagedAgentsBashToolConfigParams or BetaManagedAgentsEditToolConfigParams or BetaManagedAgentsReadToolConfigParams or 5 more`

  Configuration override for a specific tool within a toolset.

  - `BetaManagedAgentsBashToolConfigParams object`

    Configuration override for the bash tool.

    - `type: optional "bash"`

    - `name: "bash"`

      Must be "bash".

    - `enabled: optional boolean or null`

      Whether this tool is enabled and available to Claude. Overrides the default_config setting.

    - `permission_policy: optional BetaManagedAgentsAlwaysAllowPolicy or BetaManagedAgentsAlwaysAskPolicy or BetaManagedAgentsAutoPolicy or null`

      Permission policy for this tool. Controls whether tool calls are auto-approved or require confirmation.

      - `BetaManagedAgentsAlwaysAllowPolicy object`

        Tool calls are automatically approved without user confirmation.

        - `type: "always_allow"`

      - `BetaManagedAgentsAlwaysAskPolicy object`

        Tool calls require user confirmation before execution.

        - `type: "always_ask"`

      - `BetaManagedAgentsAutoPolicy object`

        The server evaluates each tool call individually. Based on the tool, its input, and the session content so far, it allows calls it judges safe to execute and denies calls it judges high-risk. If the server cannot reach a judgment, the call evaluates to ask, or to deny for some causes, such as the organization being out of credits or having reached a spend limit.

        - `type: "auto"`

  - `BetaManagedAgentsEditToolConfigParams object`

    Configuration override for the edit tool.

    - `type: optional "edit"`

    - `name: "edit"`

      Must be "edit".

    - `enabled: optional boolean or null`

      Whether this tool is enabled and available to Claude. Overrides the default_config setting.

    - `permission_policy: optional BetaManagedAgentsAlwaysAllowPolicy or BetaManagedAgentsAlwaysAskPolicy or BetaManagedAgentsAutoPolicy or null`

      Permission policy for this tool. Controls whether tool calls are auto-approved or require confirmation.

      - `BetaManagedAgentsAlwaysAllowPolicy object`

        Tool calls are automatically approved without user confirmation.

      - `BetaManagedAgentsAlwaysAskPolicy object`

        Tool calls require user confirmation before execution.

      - `BetaManagedAgentsAutoPolicy object`

        The server evaluates each tool call individually. Based on the tool, its input, and the session content so far, it allows calls it judges safe to execute and denies calls it judges high-risk. If the server cannot reach a judgment, the call evaluates to ask, or to deny for some causes, such as the organization being out of credits or having reached a spend limit.

  - `BetaManagedAgentsReadToolConfigParams object`

    Configuration override for the read tool.

    - `type: optional "read"`

    - `name: "read"`

      Must be "read".

    - `enabled: optional boolean or null`

      Whether this tool is enabled and available to Claude. Overrides the default_config setting.

    - `permission_policy: optional BetaManagedAgentsAlwaysAllowPolicy or BetaManagedAgentsAlwaysAskPolicy or BetaManagedAgentsAutoPolicy or null`

      Permission policy for this tool. Controls whether tool calls are auto-approved or require confirmation.

      - `BetaManagedAgentsAlwaysAllowPolicy object`

        Tool calls are automatically approved without user confirmation.

      - `BetaManagedAgentsAlwaysAskPolicy object`

        Tool calls require user confirmation before execution.

      - `BetaManagedAgentsAutoPolicy object`

        The server evaluates each tool call individually. Based on the tool, its input, and the session content so far, it allows calls it judges safe to execute and denies calls it judges high-risk. If the server cannot reach a judgment, the call evaluates to ask, or to deny for some causes, such as the organization being out of credits or having reached a spend limit.

  - `BetaManagedAgentsWriteToolConfigParams object`

    Configuration override for the write tool.

    - `type: optional "write"`

    - `name: "write"`

      Must be "write".

    - `enabled: optional boolean or null`

      Whether this tool is enabled and available to Claude. Overrides the default_config setting.

    - `permission_policy: optional BetaManagedAgentsAlwaysAllowPolicy or BetaManagedAgentsAlwaysAskPolicy or BetaManagedAgentsAutoPolicy or null`

      Permission policy for this tool. Controls whether tool calls are auto-approved or require confirmation.

      - `BetaManagedAgentsAlwaysAllowPolicy object`

        Tool calls are automatically approved without user confirmation.

      - `BetaManagedAgentsAlwaysAskPolicy object`

        Tool calls require user confirmation before execution.

      - `BetaManagedAgentsAutoPolicy object`

        The server evaluates each tool call individually. Based on the tool, its input, and the session content so far, it allows calls it judges safe to execute and denies calls it judges high-risk. If the server cannot reach a judgment, the call evaluates to ask, or to deny for some causes, such as the organization being out of credits or having reached a spend limit.

  - `BetaManagedAgentsGlobToolConfigParams object`

    Configuration override for the glob tool.

    - `type: optional "glob"`

    - `name: "glob"`

      Must be "glob".

    - `enabled: optional boolean or null`

      Whether this tool is enabled and available to Claude. Overrides the default_config setting.

    - `permission_policy: optional BetaManagedAgentsAlwaysAllowPolicy or BetaManagedAgentsAlwaysAskPolicy or BetaManagedAgentsAutoPolicy or null`

      Permission policy for this tool. Controls whether tool calls are auto-approved or require confirmation.

      - `BetaManagedAgentsAlwaysAllowPolicy object`

        Tool calls are automatically approved without user confirmation.

      - `BetaManagedAgentsAlwaysAskPolicy object`

        Tool calls require user confirmation before execution.

      - `BetaManagedAgentsAutoPolicy object`

        The server evaluates each tool call individually. Based on the tool, its input, and the session content so far, it allows calls it judges safe to execute and denies calls it judges high-risk. If the server cannot reach a judgment, the call evaluates to ask, or to deny for some causes, such as the organization being out of credits or having reached a spend limit.

  - `BetaManagedAgentsGrepToolConfigParams object`

    Configuration override for the grep tool.

    - `type: optional "grep"`

    - `name: "grep"`

      Must be "grep".

    - `enabled: optional boolean or null`

      Whether this tool is enabled and available to Claude. Overrides the default_config setting.

    - `permission_policy: optional BetaManagedAgentsAlwaysAllowPolicy or BetaManagedAgentsAlwaysAskPolicy or BetaManagedAgentsAutoPolicy or null`

      Permission policy for this tool. Controls whether tool calls are auto-approved or require confirmation.

      - `BetaManagedAgentsAlwaysAllowPolicy object`

        Tool calls are automatically approved without user confirmation.

      - `BetaManagedAgentsAlwaysAskPolicy object`

        Tool calls require user confirmation before execution.

      - `BetaManagedAgentsAutoPolicy object`

        The server evaluates each tool call individually. Based on the tool, its input, and the session content so far, it allows calls it judges safe to execute and denies calls it judges high-risk. If the server cannot reach a judgment, the call evaluates to ask, or to deny for some causes, such as the organization being out of credits or having reached a spend limit.

  - `BetaManagedAgentsWebFetchToolConfigParams object`

    Configuration override for the web_fetch tool.

    - `type: optional "web_fetch"`

    - `name: "web_fetch"`

      Must be "web_fetch".

    - `allowed_domains: optional array of string`

      Only fetch URLs whose host is one of these domains or a subdomain of one. Each entry is a plain hostname like "docs.example.com" (no scheme, port, or path). At most 64 entries; an empty list is rejected (omit the field instead). Cannot be combined with blocked_domains.

    - `blocked_domains: optional array of string`

      Never fetch URLs whose host is one of these domains or a subdomain of one. Each entry is a plain hostname like "ads.example.com" (no scheme, port, or path). At most 64 entries; an empty list is rejected (omit the field instead). Cannot be combined with allowed_domains.

    - `enabled: optional boolean or null`

      Whether this tool is enabled and available to Claude. Overrides the default_config setting.

    - `max_content_tokens: optional number or null`

      Maximum number of tokens of fetched text content to include in context per call. Does not apply to binary content such as PDFs.

      format: int32

    - `permission_policy: optional BetaManagedAgentsAlwaysAllowPolicy or BetaManagedAgentsAlwaysAskPolicy or BetaManagedAgentsAutoPolicy or null`

      Permission policy for this tool. Controls whether tool calls are auto-approved or require confirmation.

      - `BetaManagedAgentsAlwaysAllowPolicy object`

        Tool calls are automatically approved without user confirmation.

      - `BetaManagedAgentsAlwaysAskPolicy object`

        Tool calls require user confirmation before execution.

      - `BetaManagedAgentsAutoPolicy object`

        The server evaluates each tool call individually. Based on the tool, its input, and the session content so far, it allows calls it judges safe to execute and denies calls it judges high-risk. If the server cannot reach a judgment, the call evaluates to ask, or to deny for some causes, such as the organization being out of credits or having reached a spend limit.

    - `url_sources: optional BetaManagedAgentsWebFetchURLSourcesParams or null`

      Which sources contribute URLs the tool may fetch. Omit to allow every source.

      - `client_tool_results: optional BetaManagedAgentsWebFetchURLSourceToolFilterParams or null`

        Which custom tools' results contribute URLs that may be fetched: "all" (the default), "none", or an object of type "only" or "except" that lists tools by name. Each listed name must be a custom tool in the same tools array.

        - `BetaManagedAgentsWebFetchURLSourceShorthand = "all" or "none"`

          String form of a url_sources value that has no field other than its type: "all" means {"type": "all"} and "none" means {"type": "none"}.

          - `"all"`

          - `"none"`

        - `BetaManagedAgentsWebFetchURLSourceToolFilter = BetaManagedAgentsWebFetchURLSourceAll or BetaManagedAgentsWebFetchURLSourceNone or BetaManagedAgentsWebFetchURLSourceOnly or BetaManagedAgentsWebFetchURLSourceExcept`

          Which tools' results contribute URLs that may be fetched.

          - `BetaManagedAgentsWebFetchURLSourceAll object`

            Every URL from this source may be fetched. This is the default.

            - `type: "all"`

          - `BetaManagedAgentsWebFetchURLSourceNone object`

            This source contributes no URLs that may be fetched.

            - `type: "none"`

          - `BetaManagedAgentsWebFetchURLSourceOnly object`

            Only the named tools' results contribute URLs that may be fetched.

            - `type: "only"`

            - `tools: array of BetaManagedAgentsWebFetchURLSourceToolReference`

              The tools whose results contribute. Between 1 and 128 entries, each with a unique name. An empty list is rejected; use "none" to exclude every tool's results.

              - `type: "tool_reference"`

                Must be "tool_reference".

              - `name: string`

                Name of the tool. Matching is exact and case-sensitive.

                minLength: 1, maxLength: 128

          - `BetaManagedAgentsWebFetchURLSourceExcept object`

            Every tool's results contribute URLs that may be fetched, except the named tools' results.

            - `type: "except"`

            - `tools: array of BetaManagedAgentsWebFetchURLSourceToolReference`

              The tools whose results do not contribute. Between 1 and 128 entries, each with a unique name. An empty list is rejected; use "all" to include every tool's results.

              - `type: "tool_reference"`

                Must be "tool_reference".

              - `name: string`

                Name of the tool. Matching is exact and case-sensitive.

                minLength: 1, maxLength: 128

      - `server_tool_results: optional BetaManagedAgentsWebFetchURLSourceToolFilterParams or null`

        Which of the web_search and web_fetch tools' results contribute URLs that may be fetched: "all" (the default), "none", or an object of type "only" or "except" that lists tools by name. Each listed name must be "web_search" or "web_fetch".

      - `user_input: optional BetaManagedAgentsWebFetchURLSourceUserInputParams or null`

        Whether URLs in the text of user messages may be fetched: "all" (the default) or "none".

        - `BetaManagedAgentsWebFetchURLSourceShorthand = "all" or "none"`

          String form of a url_sources value that has no field other than its type: "all" means {"type": "all"} and "none" means {"type": "none"}.

        - `BetaManagedAgentsWebFetchURLSourceUserInput = BetaManagedAgentsWebFetchURLSourceAll or BetaManagedAgentsWebFetchURLSourceNone`

          Whether URLs in the text of user messages may be fetched.

          - `BetaManagedAgentsWebFetchURLSourceAll object`

            Every URL from this source may be fetched. This is the default.

          - `BetaManagedAgentsWebFetchURLSourceNone object`

            This source contributes no URLs that may be fetched.

  - `BetaManagedAgentsWebSearchToolConfigParams object`

    Configuration override for the web_search tool.

    - `type: optional "web_search"`

    - `name: "web_search"`

      Must be "web_search".

    - `allowed_domains: optional array of string`

      Only return search results whose host is one of these domains or a subdomain of one. Each entry is a plain hostname like "docs.example.com" (no scheme or port; an optional path suffix is accepted). At most 64 entries; an empty list is rejected (omit the field instead). Cannot be combined with blocked_domains.

    - `blocked_domains: optional array of string`

      Never return search results whose host is one of these domains or a subdomain of one. Each entry is a plain hostname like "ads.example.com" (no scheme or port; an optional path suffix is accepted). At most 64 entries; an empty list is rejected (omit the field instead). Cannot be combined with allowed_domains.

    - `enabled: optional boolean or null`

      Whether this tool is enabled and available to Claude. Overrides the default_config setting.

    - `permission_policy: optional BetaManagedAgentsAlwaysAllowPolicy or BetaManagedAgentsAlwaysAskPolicy or BetaManagedAgentsAutoPolicy or null`

      Permission policy for this tool. Controls whether tool calls are auto-approved or require confirmation.

      - `BetaManagedAgentsAlwaysAllowPolicy object`

        Tool calls are automatically approved without user confirmation.

      - `BetaManagedAgentsAlwaysAskPolicy object`

        Tool calls require user confirmation before execution.

      - `BetaManagedAgentsAutoPolicy object`

        The server evaluates each tool call individually. Based on the tool, its input, and the session content so far, it allows calls it judges safe to execute and denies calls it judges high-risk. If the server cannot reach a judgment, the call evaluates to ask, or to deny for some causes, such as the organization being out of credits or having reached a spend limit.

    - `user_location: optional BetaManagedAgentsUserLocation or null`

      Approximate user location for search result localization.

      - `type: "approximate"`

        Location precision. Only "approximate" is supported.

      - `city: optional string or null`

        City name.

        minLength: 1, maxLength: 255

      - `country: optional string or null`

        Two-letter ISO 3166-1 country code, uppercase.

        pattern: ^[A-Z]{2}$

      - `region: optional string or null`

        Region or state name.

        minLength: 1, maxLength: 255

      - `timezone: optional string or null`

        IANA timezone identifier, e.g. "America/Los_Angeles".

        minLength: 1, maxLength: 255
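
The `allowed_domains` and `blocked_domains` rules for web_fetch can be sketched as follows. The helpers `check_domain_lists` and `passes_domain_filter` are hypothetical and only approximate the server's behavior, and the config values are illustrative.

```python
from urllib.parse import urlsplit


def check_domain_lists(config: dict) -> None:
    """Hypothetical helper: raise ValueError if a web_fetch domain list is invalid."""
    if "allowed_domains" in config and "blocked_domains" in config:
        raise ValueError("allowed_domains and blocked_domains cannot be combined")
    for key in ("allowed_domains", "blocked_domains"):
        if key not in config:
            continue
        if not 1 <= len(config[key]) <= 64:
            raise ValueError(f"{key} must have 1 to 64 entries")
        for entry in config[key]:
            # A scheme, port, or path always introduces ":" or "/".
            if ":" in entry or "/" in entry:
                raise ValueError(f"{entry!r} is not a plain hostname")


def passes_domain_filter(url: str, config: dict) -> bool:
    """Hypothetical helper: apply only the domain rules to a URL."""
    host = urlsplit(url).hostname or ""

    def matches(domains: list[str]) -> bool:
        # Match the domain itself or any subdomain of it.
        return any(host == d or host.endswith("." + d) for d in domains)

    if "allowed_domains" in config:
        return matches(config["allowed_domains"])
    return not matches(config.get("blocked_domains", []))


# Illustrative override for the web_fetch tool.
web_fetch = {
    "name": "web_fetch",
    "allowed_domains": ["docs.example.com"],
    "max_content_tokens": 20000,
    "permission_policy": {"type": "always_ask"},
}
check_domain_lists(web_fetch)
print(passes_domain_filter("https://api.docs.example.com/v1", web_fetch))  # True
print(passes_domain_filter("https://notdocs.example.com/", web_fetch))  # False
```

Prefixing the domain with a dot keeps `notdocs.example.com` from matching `docs.example.com`. The web_search lists also accept a path suffix, so the plain-hostname check applies to web_fetch only.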

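The `url_sources` filters accept either a shorthand string or an object. The sketch below shows one way to read them. The helpers `normalize` and `contributes` and the custom tool names `lookup_ticket` and `read_inbox` are hypothetical.

```python
def normalize(value):
    """Hypothetical helper: expand a url_sources value to its object form."""
    if value is None:
        # Not set, which defaults to "all".
        return {"type": "all"}
    if isinstance(value, str):
        return {"type": value}  # "all" or "none" shorthand
    return value


def contributes(value, tool_name: str) -> bool:
    """Hypothetical helper: do this tool's results contribute fetchable URLs?"""
    source = normalize(value)
    if source["type"] in ("all", "none"):
        return source["type"] == "all"
    # Names are compared exactly, so case matters.
    listed = tool_name in {ref["name"] for ref in source["tools"]}
    return listed if source["type"] == "only" else not listed


# lookup_ticket is a hypothetical custom tool in the same tools array.
url_sources = {
    "user_input": "none",
    "client_tool_results": {
        "type": "only",
        "tools": [{"type": "tool_reference", "name": "lookup_ticket"}],
    },
    "server_tool_results": {
        "type": "except",
        "tools": [{"type": "tool_reference", "name": "web_fetch"}],
    },
}

print(contributes(url_sources["client_tool_results"], "lookup_ticket"))  # True
print(contributes(url_sources["client_tool_results"], "read_inbox"))  # False
print(contributes(url_sources["server_tool_results"], "web_search"))  # True
```

With these values, URLs can come from web_search results and from one custom tool, but not from user messages or web_fetch results.
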
### Beta Managed Agents Agent Toolset Default Config

- `BetaManagedAgentsAgentToolsetDefaultConfig object`

  Resolved default configuration for agent tools.

  - `enabled: boolean`

  - `permission_policy: BetaManagedAgentsAlwaysAllowPolicy or BetaManagedAgentsAlwaysAskPolicy or BetaManagedAgentsAutoPolicy`

    Permission policy for tool execution.

    - `BetaManagedAgentsAlwaysAllowPolicy object`

      Tool calls are automatically approved without user confirmation.

      - `type: "always_allow"`

    - `BetaManagedAgentsAlwaysAskPolicy object`

      Tool calls require user confirmation before execution.

      - `type: "always_ask"`

    - `BetaManagedAgentsAutoPolicy object`

      The server evaluates each tool call individually. Based on the tool, its input, and the session content so far, it allows calls it judges safe to execute and denies calls it judges high-risk. If the server cannot reach a judgment, the call evaluates to ask, or to deny for some causes, such as the organization being out of credits or having reached a spend limit.

      - `type: "auto"`

### Beta Managed Agents Agent Toolset Default Config Params

- `BetaManagedAgentsAgentToolsetDefaultConfigParams object`

  Default configuration for all tools in a toolset.

  - `enabled: optional boolean or null`

    Whether tools are enabled and available to Claude by default. Defaults to true if not specified.

  - `permission_policy: optional BetaManagedAgentsAlwaysAllowPolicy or BetaManagedAgentsAlwaysAskPolicy or BetaManagedAgentsAutoPolicy or null`

    Default permission policy for tools. Controls whether tool calls are auto-approved or require confirmation.

    - `BetaManagedAgentsAlwaysAllowPolicy object`

      Tool calls are automatically approved without user confirmation.

      - `type: "always_allow"`

    - `BetaManagedAgentsAlwaysAskPolicy object`

      Tool calls require user confirmation before execution.

      - `type: "always_ask"`

    - `BetaManagedAgentsAutoPolicy object`

      The server evaluates each tool call individually. Based on the tool, its input, and the session content so far, it allows calls it judges safe to execute and denies calls it judges high-risk. If the server cannot reach a judgment, the call evaluates to ask, or to deny for some causes, such as the organization being out of credits or having reached a spend limit.

      - `type: "auto"`

### Beta Managed Agents Agent Toolset20260401

- `BetaManagedAgentsAgentToolset20260401 object`

  - `type: "agent_toolset_20260401"`

  - `configs: array of BetaManagedAgentsAgentToolConfig`

    - `BetaManagedAgentsBashToolConfig object`

      Configuration for the bash tool.

      - `type: "bash"`

      - `enabled: boolean`

      - `name: "bash"`

      - `permission_policy: BetaManagedAgentsAlwaysAllowPolicy or BetaManagedAgentsAlwaysAskPolicy or BetaManagedAgentsAutoPolicy`

        Permission policy for tool execution.

        - `BetaManagedAgentsAlwaysAllowPolicy object`

          Tool calls are automatically approved without user confirmation.

          - `type: "always_allow"`

        - `BetaManagedAgentsAlwaysAskPolicy object`

          Tool calls require user confirmation before execution.

          - `type: "always_ask"`

        - `BetaManagedAgentsAutoPolicy object`

          The server evaluates each tool call individually. Based on the tool, its input, and the session content so far, it allows calls it judges safe to execute and denies calls it judges high-risk. If the server cannot reach a judgment, the call evaluates to ask, or to deny for some causes, such as the organization being out of credits or having reached a spend limit.

          - `type: "auto"`

    - `BetaManagedAgentsEditToolConfig object`

      Configuration for the edit tool.

      - `type: "edit"`

      - `enabled: boolean`

      - `name: "edit"`

      - `permission_policy: BetaManagedAgentsAlwaysAllowPolicy or BetaManagedAgentsAlwaysAskPolicy or BetaManagedAgentsAutoPolicy`

        Permission policy for tool execution.

        - `BetaManagedAgentsAlwaysAllowPolicy object`

          Tool calls are automatically approved without user confirmation.

        - `BetaManagedAgentsAlwaysAskPolicy object`

          Tool calls require user confirmation before execution.

        - `BetaManagedAgentsAutoPolicy object`

          The server evaluates each tool call individually. Based on the tool, its input, and the session content so far, it allows calls it judges safe to execute and denies calls it judges high-risk. If the server cannot reach a judgment, the call evaluates to ask, or to deny for some causes, such as the organization being out of credits or having reached a spend limit.

    - `BetaManagedAgentsReadToolConfig object`

      Configuration for the read tool.

      - `type: "read"`

      - `enabled: boolean`

      - `name: "read"`

      - `permission_policy: BetaManagedAgentsAlwaysAllowPolicy or BetaManagedAgentsAlwaysAskPolicy or BetaManagedAgentsAutoPolicy`

        Permission policy for tool execution.

        - `BetaManagedAgentsAlwaysAllowPolicy object`

          Tool calls are automatically approved without user confirmation.

        - `BetaManagedAgentsAlwaysAskPolicy object`

          Tool calls require user confirmation before execution.

        - `BetaManagedAgentsAutoPolicy object`

          The server evaluates each tool call individually. Based on the tool, its input, and the session content so far, it allows calls it judges safe to execute and denies calls it judges high-risk. If the server cannot reach a judgment, the call evaluates to ask, or to deny for some causes, such as the organization being out of credits or having reached a spend limit.

    - `BetaManagedAgentsWriteToolConfig object`

      Configuration for the write tool.

      - `type: "write"`

      - `enabled: boolean`

      - `name: "write"`

      - `permission_policy: BetaManagedAgentsAlwaysAllowPolicy or BetaManagedAgentsAlwaysAskPolicy or BetaManagedAgentsAutoPolicy`

        Permission policy for tool execution.

        - `BetaManagedAgentsAlwaysAllowPolicy object`

          Tool calls are automatically approved without user confirmation.

        - `BetaManagedAgentsAlwaysAskPolicy object`

          Tool calls require user confirmation before execution.

        - `BetaManagedAgentsAutoPolicy object`

          The server evaluates each tool call individually. Based on the tool, its input, and the session content so far, it allows calls it judges safe to execute and denies calls it judges high-risk. If the server cannot reach a judgment, the call evaluates to ask, or to deny for some causes, such as the organization being out of credits or having reached a spend limit.

    - `BetaManagedAgentsGlobToolConfig object`

      Configuration for the glob tool.

      - `type: "glob"`

      - `enabled: boolean`

      - `name: "glob"`

      - `permission_policy: BetaManagedAgentsAlwaysAllowPolicy or BetaManagedAgentsAlwaysAskPolicy or BetaManagedAgentsAutoPolicy`

        Permission policy for tool execution.

        - `BetaManagedAgentsAlwaysAllowPolicy object`

          Tool calls are automatically approved without user confirmation.

        - `BetaManagedAgentsAlwaysAskPolicy object`

          Tool calls require user confirmation before execution.

        - `BetaManagedAgentsAutoPolicy object`

          The server evaluates each tool call individually. Based on the tool, its input, and the session content so far, it allows calls it judges safe to execute and denies calls it judges high-risk. If the server cannot reach a judgment, the call evaluates to ask, or to deny for some causes, such as the organization being out of credits or having reached a spend limit.

    - `BetaManagedAgentsGrepToolConfig object`

      Configuration for the grep tool.

      - `type: "grep"`

      - `enabled: boolean`

      - `name: "grep"`

      - `permission_policy: BetaManagedAgentsAlwaysAllowPolicy or BetaManagedAgentsAlwaysAskPolicy or BetaManagedAgentsAutoPolicy`

        Permission policy for tool execution.

        - `BetaManagedAgentsAlwaysAllowPolicy object`

          Tool calls are automatically approved without user confirmation.

        - `BetaManagedAgentsAlwaysAskPolicy object`

          Tool calls require user confirmation before execution.

        - `BetaManagedAgentsAutoPolicy object`

          The server evaluates each tool call individually. Based on the tool, its input, and the session content so far, it allows calls it judges safe to execute and denies calls it judges high-risk. If the server cannot reach a judgment, the call evaluates to ask, or to deny for some causes, such as the organization being out of credits or having reached a spend limit.

    - `BetaManagedAgentsWebFetchToolConfig object`

      Configuration for the web_fetch tool.

      - `type: "web_fetch"`

      - `enabled: boolean`

      - `name: "web_fetch"`

      - `permission_policy: BetaManagedAgentsAlwaysAllowPolicy or BetaManagedAgentsAlwaysAskPolicy or BetaManagedAgentsAutoPolicy`

        Permission policy for tool execution.

        - `BetaManagedAgentsAlwaysAllowPolicy object`

          Tool calls are automatically approved without user confirmation.

        - `BetaManagedAgentsAlwaysAskPolicy object`

          Tool calls require user confirmation before execution.

        - `BetaManagedAgentsAutoPolicy object`

          The server evaluates each tool call individually. Based on the tool, its input, and the session content so far, it allows calls it judges safe to execute and denies calls it judges high-risk. If the server cannot reach a judgment, the call evaluates to ask, or to deny for some causes, such as the organization being out of credits or having reached a spend limit.

      - `url_sources: BetaManagedAgentsWebFetchURLSources or null`

        Which sources contribute URLs the tool may fetch, always in the object form. Null when not set, which allows every source.

        - `client_tool_results: BetaManagedAgentsWebFetchURLSourceToolFilter or null`

          Which custom tools' results contribute URLs that may be fetched. Null when not set, which allows every custom tool's results.

          - `BetaManagedAgentsWebFetchURLSourceAll object`

            Every URL from this source may be fetched. This is the default.

            - `type: "all"`

          - `BetaManagedAgentsWebFetchURLSourceNone object`

            This source contributes no URLs that may be fetched.

            - `type: "none"`

          - `BetaManagedAgentsWebFetchURLSourceOnly object`

            Only the named tools' results contribute URLs that may be fetched.

            - `type: "only"`

            - `tools: array of BetaManagedAgentsWebFetchURLSourceToolReference`

              The tools whose results contribute. Between 1 and 128 entries, each with a unique name. An empty list is rejected; use "none" to exclude every tool's results.

              - `type: "tool_reference"`

                Must be "tool_reference".

              - `name: string`

                Name of the tool. Matching is exact and case-sensitive.

                minLength: 1, maxLength: 128

          - `BetaManagedAgentsWebFetchURLSourceExcept object`

            Every tool's results contribute URLs that may be fetched, except the named tools' results.

            - `type: "except"`

            - `tools: array of BetaManagedAgentsWebFetchURLSourceToolReference`

              The tools whose results do not contribute. Between 1 and 128 entries, each with a unique name. An empty list is rejected; use "all" to include every tool's results.

              - `type: "tool_reference"`

                Must be "tool_reference".

              - `name: string`

                Name of the tool. Matching is exact and case-sensitive.

                minLength: 1, maxLength: 128

        - `server_tool_results: BetaManagedAgentsWebFetchURLSourceToolFilter or null`

          Which of the web_search and web_fetch tools' results contribute URLs that may be fetched. Null when not set, which allows both.

        - `user_input: BetaManagedAgentsWebFetchURLSourceUserInput or null`

          Whether URLs in the text of user messages may be fetched. Null when not set, which allows them.

          - `BetaManagedAgentsWebFetchURLSourceAll object`

            Every URL from this source may be fetched. This is the default.

          - `BetaManagedAgentsWebFetchURLSourceNone object`

            This source contributes no URLs that may be fetched.

      - `allowed_domains: optional array of string`

      - `blocked_domains: optional array of string`

      - `max_content_tokens: optional number or null`

        format: int32

    - `BetaManagedAgentsWebSearchToolConfig object`

      Configuration for the web_search tool.

      - `type: "web_search"`

      - `enabled: boolean`

      - `name: "web_search"`

      - `permission_policy: BetaManagedAgentsAlwaysAllowPolicy or BetaManagedAgentsAlwaysAskPolicy or BetaManagedAgentsAutoPolicy`

        Permission policy for tool execution.

        - `BetaManagedAgentsAlwaysAllowPolicy object`

          Tool calls are automatically approved without user confirmation.

        - `BetaManagedAgentsAlwaysAskPolicy object`

          Tool calls require user confirmation before execution.

        - `BetaManagedAgentsAutoPolicy object`

          The server evaluates each tool call individually. Based on the tool, its input, and the session content so far, it allows calls it judges safe to execute and denies calls it judges high-risk. If the server cannot reach a judgment, the call evaluates to ask, or to deny for some causes, such as the organization being out of credits or having reached a spend limit.

      - `allowed_domains: optional array of string`

      - `blocked_domains: optional array of string`

      - `user_location: optional BetaManagedAgentsUserLocation or null`

        Approximate user location for search result localization.

        - `type: "approximate"`

          Location precision. Only "approximate" is supported.

        - `city: optional string or null`

          City name.

          minLength: 1, maxLength: 255

        - `country: optional string or null`

          Two-letter ISO 3166-1 country code, uppercase.

          pattern: ^[A-Z]{2}$

        - `region: optional string or null`

          Region or state name.

          minLength: 1, maxLength: 255

        - `timezone: optional string or null`

          IANA timezone identifier, e.g. "America/Los_Angeles".

          minLength: 1, maxLength: 255

  - `default_config: BetaManagedAgentsAgentToolsetDefaultConfig`

    Resolved default configuration for agent tools.

    - `enabled: boolean`

    - `permission_policy: BetaManagedAgentsAlwaysAllowPolicy or BetaManagedAgentsAlwaysAskPolicy or BetaManagedAgentsAutoPolicy`

      Permission policy for tool execution.

      - `BetaManagedAgentsAlwaysAllowPolicy object`

        Tool calls are automatically approved without user confirmation.

      - `BetaManagedAgentsAlwaysAskPolicy object`

        Tool calls require user confirmation before execution.

      - `BetaManagedAgentsAutoPolicy object`

        The server decides each tool call individually. From the tool, its input, and the session content so far, it judges whether the call is safe to execute or high-risk: a safe call evaluates to allow, and a high-risk call evaluates to deny. If the server cannot reach a judgment, the call evaluates to ask or, for some causes, to deny (for example, when the organization is out of credits or has reached a spend limit).
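
The `user_location` constraints listed above can be checked locally. This is a minimal sketch, not the server's validation: the helper `check_user_location` and the sample city and region values are hypothetical, and the sketch assumes lengths are counted in characters.

```python
import re

# Pattern copied from the `country` field description.
COUNTRY_PATTERN = re.compile(r"^[A-Z]{2}$")


def check_user_location(location: dict) -> list[str]:
    """Hypothetical helper: return the names of fields that break a listed constraint."""
    problems = []
    if location.get("type") != "approximate":
        problems.append("type")
    country = location.get("country")
    if country is not None and not COUNTRY_PATTERN.fullmatch(country):
        problems.append("country")
    for field in ("city", "region", "timezone"):
        value = location.get(field)
        # Assumption: the 1 to 255 limit is counted in characters.
        if value is not None and not 1 <= len(value) <= 255:
            problems.append(field)
    return problems


# Hypothetical sample values.
user_location = {
    "type": "approximate",
    "city": "Los Angeles",
    "region": "California",
    "country": "US",
    "timezone": "America/Los_Angeles",
}
```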

### Beta Managed Agents Agent Toolset20260401 Bash Input

- `BetaManagedAgentsAgentToolset20260401BashInput object`

  Input payload for the `bash` tool of the
  `agent_toolset_20260401` toolset. All fields are optional;
  a normal invocation supplies `command`, while `restart=true`
  (with no `command`) restarts the runner-side bash session.

  - `command: optional string`

    Shell command to execute. Omit only when `restart` is true.

  - `restart: optional boolean`

    When true, restart the persistent bash session instead of
    running a command. Subsequent calls without `restart` will
    run against the fresh session.

  - `timeout_ms: optional number`

    Per-call timeout in milliseconds. Defaults to the
    runner-wide tool timeout when omitted or zero.

    minimum: 0
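
The two kinds of `bash` invocation, and the timeout fallback rule, can be sketched as follows. The command text, the timeout value, and the helper `effective_timeout_ms` are hypothetical; only the field names and the fallback rule come from the schema above.

```python
# A normal invocation supplies `command` (the command and timeout are hypothetical).
run_command = {"command": "ls -la", "timeout_ms": 30000}

# A restart omits `command`.
restart_session = {"restart": True}


def effective_timeout_ms(payload: dict, runner_default_ms: int) -> int:
    """Hypothetical helper: an omitted or zero `timeout_ms` falls back to the runner default."""
    return payload.get("timeout_ms") or runner_default_ms
```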

### Beta Managed Agents Agent Toolset20260401 Edit Input

- `BetaManagedAgentsAgentToolset20260401EditInput object`

  Input payload for the `edit` tool. Performs a string
  replacement in the named file; by default `old_string` must
  occur exactly once.

  - `file_path: string`

    Path of the file to edit.

  - `new_string: string`

    Replacement text.

  - `old_string: string`

    Substring to find and replace.

  - `replace_all: optional boolean`

    When true, replace every occurrence of `old_string`
    instead of requiring a unique match.
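
The uniqueness rule can be sketched on an in-memory string. This is an illustration of the described behavior, not the runner's implementation: `apply_edit` is hypothetical.

```python
def apply_edit(
    text: str, old_string: str, new_string: str, replace_all: bool = False
) -> str:
    """Hypothetical model of the `edit` tool's string replacement."""
    if replace_all:
        return text.replace(old_string, new_string)
    count = text.count(old_string)
    if count != 1:
        # By default, `old_string` must occur exactly once.
        raise ValueError(f"expected exactly one match, found {count}")
    return text.replace(old_string, new_string, 1)
```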

### Beta Managed Agents Agent Toolset20260401 Glob Input

- `BetaManagedAgentsAgentToolset20260401GlobInput object`

  Input payload for the `glob` tool. Returns paths matching a
  doublestar glob pattern, newest first.

  - `pattern: string`

    Doublestar glob pattern (e.g. `**/*.go`). Absolute patterns
    are only permitted when the runner is configured to allow
    them.

  - `path: optional string`

    Optional directory root to search under. Defaults to the
    runner's working directory.
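
A rough local equivalent of this behavior is sketched here. It uses Python's `pathlib` globbing as a stand-in for the runner's doublestar matcher, which may differ in edge cases, and it orders the results by modification time, which is what Claude Code's Glob tool sorts by. The helper `glob_newest_first` is hypothetical.

```python
from pathlib import Path


def glob_newest_first(pattern: str, path: str = ".") -> list[str]:
    """Hypothetical stand-in for the `glob` tool, for relative patterns only."""
    matches = Path(path).glob(pattern)
    # Sort by modification time, descending, so the newest paths come first.
    ordered = sorted(matches, key=lambda p: p.stat().st_mtime, reverse=True)
    return [str(p) for p in ordered]
```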

### Beta Managed Agents Agent Toolset20260401 Grep Input

- `BetaManagedAgentsAgentToolset20260401GrepInput object`

  Input payload for the `grep` tool. Searches file contents for
  a regular expression, returning matching lines.

  - `pattern: string`

    Regular expression to search for.

  - `path: optional string`

    Optional directory root to search under. Defaults to the
    runner's working directory.
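
A minimal sketch of a line-oriented search under a directory root follows. Python's `re` syntax stands in for the runner's regular expression dialect, which is not specified here; the helper `grep` is hypothetical.

```python
import re
from pathlib import Path


def grep(pattern: str, path: str = ".") -> list[str]:
    """Hypothetical stand-in for the `grep` tool."""
    regex = re.compile(pattern)
    hits = []
    for file in sorted(Path(path).rglob("*")):
        if not file.is_file():
            continue
        text = file.read_text(encoding="utf-8", errors="replace")
        for line in text.splitlines():
            if regex.search(line):
                hits.append(line)
    return hits
```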

### Beta Managed Agents Agent Toolset20260401 Params

- `BetaManagedAgentsAgentToolset20260401Params object`

  Configuration for built-in agent tools. Use this to enable or disable groups of tools available to the agent.

  - `type: "agent_toolset_20260401"`

  - `configs: optional array of BetaManagedAgentsAgentToolConfigParams`

    Per-tool configuration overrides.

    - `BetaManagedAgentsBashToolConfigParams object`

      Configuration override for the bash tool.

      - `type: optional "bash"`

      - `name: "bash"`

        Must be "bash".

      - `enabled: optional boolean or null`

        Whether this tool is enabled and available to Claude. Overrides the default_config setting.

      - `permission_policy: optional BetaManagedAgentsAlwaysAllowPolicy or BetaManagedAgentsAlwaysAskPolicy or BetaManagedAgentsAutoPolicy or null`

        Permission policy for this tool. Controls whether tool calls are auto-approved or require confirmation.

        - `BetaManagedAgentsAlwaysAllowPolicy object`

          Tool calls are automatically approved without user confirmation.

          - `type: "always_allow"`

        - `BetaManagedAgentsAlwaysAskPolicy object`

          Tool calls require user confirmation before execution.

          - `type: "always_ask"`

        - `BetaManagedAgentsAutoPolicy object`

          The server decides each tool call individually. From the tool, its input, and the session content so far, it judges whether the call is safe to execute or high-risk: a safe call evaluates to allow, and a high-risk call evaluates to deny. If the server cannot reach a judgment, the call evaluates to ask or, for some causes, to deny (for example, when the organization is out of credits or has reached a spend limit).

          - `type: "auto"`

    - `BetaManagedAgentsEditToolConfigParams object`

      Configuration override for the edit tool.

      - `type: optional "edit"`

      - `name: "edit"`

        Must be "edit".

      - `enabled: optional boolean or null`

        Whether this tool is enabled and available to Claude. Overrides the default_config setting.

      - `permission_policy: optional BetaManagedAgentsAlwaysAllowPolicy or BetaManagedAgentsAlwaysAskPolicy or BetaManagedAgentsAutoPolicy or null`

        Permission policy for this tool. Controls whether tool calls are auto-approved or require confirmation.

        - `BetaManagedAgentsAlwaysAllowPolicy object`

          Tool calls are automatically approved without user confirmation.

        - `BetaManagedAgentsAlwaysAskPolicy object`

          Tool calls require user confirmation before execution.

        - `BetaManagedAgentsAutoPolicy object`

          The server decides each tool call individually. From the tool, its input, and the session content so far, it judges whether the call is safe to execute or high-risk: a safe call evaluates to allow, and a high-risk call evaluates to deny. If the server cannot reach a judgment, the call evaluates to ask or, for some causes, to deny (for example, when the organization is out of credits or has reached a spend limit).

    - `BetaManagedAgentsReadToolConfigParams object`

      Configuration override for the read tool.

      - `type: optional "read"`

      - `name: "read"`

        Must be "read".

      - `enabled: optional boolean or null`

        Whether this tool is enabled and available to Claude. Overrides the default_config setting.

      - `permission_policy: optional BetaManagedAgentsAlwaysAllowPolicy or BetaManagedAgentsAlwaysAskPolicy or BetaManagedAgentsAutoPolicy or null`

        Permission policy for this tool. Controls whether tool calls are auto-approved or require confirmation.

        - `BetaManagedAgentsAlwaysAllowPolicy object`

          Tool calls are automatically approved without user confirmation.

        - `BetaManagedAgentsAlwaysAskPolicy object`

          Tool calls require user confirmation before execution.

        - `BetaManagedAgentsAutoPolicy object`

          The server decides each tool call individually. From the tool, its input, and the session content so far, it judges whether the call is safe to execute or high-risk: a safe call evaluates to allow, and a high-risk call evaluates to deny. If the server cannot reach a judgment, the call evaluates to ask or, for some causes, to deny (for example, when the organization is out of credits or has reached a spend limit).

    - `BetaManagedAgentsWriteToolConfigParams object`

      Configuration override for the write tool.

      - `type: optional "write"`

      - `name: "write"`

        Must be "write".

      - `enabled: optional boolean or null`

        Whether this tool is enabled and available to Claude. Overrides the default_config setting.

      - `permission_policy: optional BetaManagedAgentsAlwaysAllowPolicy or BetaManagedAgentsAlwaysAskPolicy or BetaManagedAgentsAutoPolicy or null`

        Permission policy for this tool. Controls whether tool calls are auto-approved or require confirmation.

        - `BetaManagedAgentsAlwaysAllowPolicy object`

          Tool calls are automatically approved without user confirmation.

        - `BetaManagedAgentsAlwaysAskPolicy object`

          Tool calls require user confirmation before execution.

        - `BetaManagedAgentsAutoPolicy object`

          The server decides each tool call individually. From the tool, its input, and the session content so far, it judges whether the call is safe to execute or high-risk: a safe call evaluates to allow, and a high-risk call evaluates to deny. If the server cannot reach a judgment, the call evaluates to ask or, for some causes, to deny (for example, when the organization is out of credits or has reached a spend limit).

    - `BetaManagedAgentsGlobToolConfigParams object`

      Configuration override for the glob tool.

      - `type: optional "glob"`

      - `name: "glob"`

        Must be "glob".

      - `enabled: optional boolean or null`

        Whether this tool is enabled and available to Claude. Overrides the default_config setting.

      - `permission_policy: optional BetaManagedAgentsAlwaysAllowPolicy or BetaManagedAgentsAlwaysAskPolicy or BetaManagedAgentsAutoPolicy or null`

        Permission policy for this tool. Controls whether tool calls are auto-approved or require confirmation.

        - `BetaManagedAgentsAlwaysAllowPolicy object`

          Tool calls are automatically approved without user confirmation.

        - `BetaManagedAgentsAlwaysAskPolicy object`

          Tool calls require user confirmation before execution.

        - `BetaManagedAgentsAutoPolicy object`

          The server decides each tool call individually. From the tool, its input, and the session content so far, it judges whether the call is safe to execute or high-risk: a safe call evaluates to allow, and a high-risk call evaluates to deny. If the server cannot reach a judgment, the call evaluates to ask or, for some causes, to deny (for example, when the organization is out of credits or has reached a spend limit).

    - `BetaManagedAgentsGrepToolConfigParams object`

      Configuration override for the grep tool.

      - `type: optional "grep"`

      - `name: "grep"`

        Must be "grep".

      - `enabled: optional boolean or null`

        Whether this tool is enabled and available to Claude. Overrides the default_config setting.

      - `permission_policy: optional BetaManagedAgentsAlwaysAllowPolicy or BetaManagedAgentsAlwaysAskPolicy or BetaManagedAgentsAutoPolicy or null`

        Permission policy for this tool. Controls whether tool calls are auto-approved or require confirmation.

        - `BetaManagedAgentsAlwaysAllowPolicy object`

          Tool calls are automatically approved without user confirmation.

        - `BetaManagedAgentsAlwaysAskPolicy object`

          Tool calls require user confirmation before execution.

        - `BetaManagedAgentsAutoPolicy object`

          The server decides each tool call individually. From the tool, its input, and the session content so far, it judges whether the call is safe to execute or high-risk: a safe call evaluates to allow, and a high-risk call evaluates to deny. If the server cannot reach a judgment, the call evaluates to ask or, for some causes, to deny (for example, when the organization is out of credits or has reached a spend limit).

    - `BetaManagedAgentsWebFetchToolConfigParams object`

      Configuration override for the web_fetch tool.

      - `type: optional "web_fetch"`

      - `name: "web_fetch"`

        Must be "web_fetch".

      - `allowed_domains: optional array of string`

        Only fetch URLs whose host is one of these domains or a subdomain of one. Each entry is a plain hostname like "docs.example.com" (no scheme, port, or path). At most 64 entries; an empty list is rejected (omit the field instead). Cannot be combined with blocked_domains.

      - `blocked_domains: optional array of string`

        Never fetch URLs whose host is one of these domains or a subdomain of one. Each entry is a plain hostname like "ads.example.com" (no scheme, port, or path). At most 64 entries; an empty list is rejected (omit the field instead). Cannot be combined with allowed_domains.

      - `enabled: optional boolean or null`

        Whether this tool is enabled and available to Claude. Overrides the default_config setting.

      - `max_content_tokens: optional number or null`

        Maximum number of tokens of fetched text content to include in context per call. Does not apply to binary content such as PDFs.

        format: int32

      - `permission_policy: optional BetaManagedAgentsAlwaysAllowPolicy or BetaManagedAgentsAlwaysAskPolicy or BetaManagedAgentsAutoPolicy or null`

        Permission policy for this tool. Controls whether tool calls are auto-approved or require confirmation.

        - `BetaManagedAgentsAlwaysAllowPolicy object`

          Tool calls are automatically approved without user confirmation.

        - `BetaManagedAgentsAlwaysAskPolicy object`

          Tool calls require user confirmation before execution.

        - `BetaManagedAgentsAutoPolicy object`

          The server decides each tool call individually. From the tool, its input, and the session content so far, it judges whether the call is safe to execute or high-risk: a safe call evaluates to allow, and a high-risk call evaluates to deny. If the server cannot reach a judgment, the call evaluates to ask or, for some causes, to deny (for example, when the organization is out of credits or has reached a spend limit).

      - `url_sources: optional BetaManagedAgentsWebFetchURLSourcesParams or null`

        Which sources contribute URLs the tool may fetch. Omit to allow every source.

        - `client_tool_results: optional BetaManagedAgentsWebFetchURLSourceToolFilterParams or null`

          Which custom tools' results contribute URLs that may be fetched: "all" (the default), "none", or an "only" or "except" list. Each name in a list must be a custom tool in the same `tools` array.

          - `BetaManagedAgentsWebFetchURLSourceShorthand = "all" or "none"`

            String shorthand for a `url_sources` value whose only field is `type`: "all" means `{"type": "all"}` and "none" means `{"type": "none"}`.

            - `"all"`

            - `"none"`

          - `BetaManagedAgentsWebFetchURLSourceToolFilter = BetaManagedAgentsWebFetchURLSourceAll or BetaManagedAgentsWebFetchURLSourceNone or BetaManagedAgentsWebFetchURLSourceOnly or BetaManagedAgentsWebFetchURLSourceExcept`

            Which tools' results contribute URLs that may be fetched.

            - `BetaManagedAgentsWebFetchURLSourceAll object`

              Every URL from this source may be fetched. This is the default.

              - `type: "all"`

            - `BetaManagedAgentsWebFetchURLSourceNone object`

              This source contributes no URLs that may be fetched.

              - `type: "none"`

            - `BetaManagedAgentsWebFetchURLSourceOnly object`

              Only the named tools' results contribute URLs that may be fetched.

              - `type: "only"`

              - `tools: array of BetaManagedAgentsWebFetchURLSourceToolReference`

                The tools whose results contribute. Between 1 and 128 entries, each with a different name. An empty list is rejected; use "none" to exclude every tool's results.

                - `type: "tool_reference"`

                  Must be "tool_reference".

                - `name: string`

                  Name of the tool. Matching is exact and case-sensitive.

                  minLength: 1, maxLength: 128

            - `BetaManagedAgentsWebFetchURLSourceExcept object`

              Every tool's results contribute URLs that may be fetched, except the named tools' results.

              - `type: "except"`

              - `tools: array of BetaManagedAgentsWebFetchURLSourceToolReference`

                The tools whose results do not contribute. Between 1 and 128 entries, each with a different name. An empty list is rejected; use "all" to include every tool's results.

                - `type: "tool_reference"`

                  Must be "tool_reference".

                - `name: string`

                  Name of the tool. Matching is exact and case-sensitive.

                  minLength: 1, maxLength: 128

        - `server_tool_results: optional BetaManagedAgentsWebFetchURLSourceToolFilterParams or null`

          Which of the `web_search` and `web_fetch` tools' results contribute URLs that may be fetched: "all" (the default), "none", or an "only" or "except" list. Each name in a list must be "web_search" or "web_fetch".

        - `user_input: optional BetaManagedAgentsWebFetchURLSourceUserInputParams or null`

          Whether URLs in the text of user messages may be fetched: "all" (the default) or "none".

          - `BetaManagedAgentsWebFetchURLSourceShorthand = "all" or "none"`

            String shorthand for a `url_sources` value whose only field is `type`: "all" means `{"type": "all"}` and "none" means `{"type": "none"}`.

          - `BetaManagedAgentsWebFetchURLSourceUserInput = BetaManagedAgentsWebFetchURLSourceAll or BetaManagedAgentsWebFetchURLSourceNone`

            Whether URLs in the text of user messages may be fetched.

            - `BetaManagedAgentsWebFetchURLSourceAll object`

              Every URL from this source may be fetched. This is the default.

            - `BetaManagedAgentsWebFetchURLSourceNone object`

              This source contributes no URLs that may be fetched.

    - `BetaManagedAgentsWebSearchToolConfigParams object`

      Configuration override for the web_search tool.

      - `type: optional "web_search"`

      - `name: "web_search"`

        Must be "web_search".

      - `allowed_domains: optional array of string`

        Only return search results whose host is one of these domains or a subdomain of one. Each entry is a plain hostname like "docs.example.com" (no scheme or port; an optional path suffix is accepted). At most 64 entries; an empty list is rejected (omit the field instead). Cannot be combined with blocked_domains.

      - `blocked_domains: optional array of string`

        Never return search results whose host is one of these domains or a subdomain of one. Each entry is a plain hostname like "ads.example.com" (no scheme or port; an optional path suffix is accepted). At most 64 entries; an empty list is rejected (omit the field instead). Cannot be combined with allowed_domains.

      - `enabled: optional boolean or null`

        Whether this tool is enabled and available to Claude. Overrides the default_config setting.

      - `permission_policy: optional BetaManagedAgentsAlwaysAllowPolicy or BetaManagedAgentsAlwaysAskPolicy or BetaManagedAgentsAutoPolicy or null`

        Permission policy for this tool. Controls whether tool calls are auto-approved or require confirmation.

        - `BetaManagedAgentsAlwaysAllowPolicy object`

          Tool calls are automatically approved without user confirmation.

        - `BetaManagedAgentsAlwaysAskPolicy object`

          Tool calls require user confirmation before execution.

        - `BetaManagedAgentsAutoPolicy object`

          The server decides each tool call individually. From the tool, its input, and the session content so far, it judges whether the call is safe to execute or high-risk: a safe call evaluates to allow, and a high-risk call evaluates to deny. If the server cannot reach a judgment, the call evaluates to ask or, for some causes, to deny (for example, when the organization is out of credits or has reached a spend limit).

      - `user_location: optional BetaManagedAgentsUserLocation or null`

        Approximate user location for search result localization.

        - `type: "approximate"`

          Location precision. Only "approximate" is supported.

        - `city: optional string or null`

          City name.

          minLength: 1, maxLength: 255

        - `country: optional string or null`

          Two-letter ISO 3166-1 country code, uppercase.

          pattern: ^[A-Z]{2}$

        - `region: optional string or null`

          Region or state name.

          minLength: 1, maxLength: 255

        - `timezone: optional string or null`

          IANA timezone identifier, e.g. "America/Los_Angeles".

          minLength: 1, maxLength: 255

  - `default_config: optional BetaManagedAgentsAgentToolsetDefaultConfigParams or null`

    Default configuration applied to all tools in this set.

    - `enabled: optional boolean or null`

      Whether tools are enabled and available to Claude by default. Defaults to true if not specified.

    - `permission_policy: optional BetaManagedAgentsAlwaysAllowPolicy or BetaManagedAgentsAlwaysAskPolicy or BetaManagedAgentsAutoPolicy or null`

      Default permission policy for tools. Controls whether tool calls are auto-approved or require confirmation.

      - `BetaManagedAgentsAlwaysAllowPolicy object`

        Tool calls are automatically approved without user confirmation.

      - `BetaManagedAgentsAlwaysAskPolicy object`

        Tool calls require user confirmation before execution.

      - `BetaManagedAgentsAutoPolicy object`

        The server decides each tool call individually. From the tool, its input, and the session content so far, it judges whether the call is safe to execute or high-risk: a safe call evaluates to allow, and a high-risk call evaluates to deny. If the server cannot reach a judgment, the call evaluates to ask or, for some causes, to deny (for example, when the organization is out of credits or has reached a spend limit).
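
The fields above combine into a payload like the following sketch, which also models three of the stated rules: per-tool `enabled` overriding `default_config`, `url_sources` filtering, and domain or subdomain matching. The chosen settings and the helpers `is_enabled`, `source_allows`, and `host_matches` are hypothetical.

```python
# Hypothetical settings; field names follow the schema above.
toolset = {
    "type": "agent_toolset_20260401",
    "default_config": {"enabled": True, "permission_policy": {"type": "always_ask"}},
    "configs": [
        {"name": "read", "permission_policy": {"type": "always_allow"}},
        {"name": "bash", "enabled": False},
        {
            "name": "web_fetch",
            "allowed_domains": ["docs.example.com"],
            "url_sources": {
                "client_tool_results": "none",  # Shorthand for {"type": "none"}.
                "server_tool_results": {
                    "type": "only",
                    "tools": [{"type": "tool_reference", "name": "web_search"}],
                },
            },
        },
    ],
}


def is_enabled(toolset: dict, name: str) -> bool:
    """Hypothetical helper: per-tool `enabled` wins, then `default_config`, then true."""
    for config in toolset.get("configs", []):
        if config["name"] == name and "enabled" in config:
            return config["enabled"]
    return toolset.get("default_config", {}).get("enabled", True)


def source_allows(source, tool_name: str) -> bool:
    """Hypothetical helper: do this tool's results contribute fetchable URLs?"""
    if source is None:
        return True  # "all" is the default.
    if isinstance(source, str):
        source = {"type": source}  # Expand the string shorthand.
    if source["type"] in ("all", "none"):
        return source["type"] == "all"
    # Names are compared exactly, so case matters.
    listed = any(tool["name"] == tool_name for tool in source["tools"])
    return listed if source["type"] == "only" else not listed


def host_matches(host: str, domains: list[str]) -> bool:
    """Hypothetical helper: is `host` a listed domain or a subdomain of one?"""
    return any(host == d or host.endswith("." + d) for d in domains)
```

The leading dot in `host_matches` matters: without it, `baddocs.example.com` would be mistaken for a subdomain of `docs.example.com`.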

### Beta Managed Agents Agent Toolset20260401 Read Input

- `BetaManagedAgentsAgentToolset20260401ReadInput object`

  Input payload for the `read` tool. Reads a file at a path
  relative to the runner's working directory (or at an absolute
  path when the runner permits it).

  - `file_path: string`

    Path of the file to read.

  - `view_range: optional array of number`

    Optional 1-indexed, inclusive `[start_line, end_line]`
    range. When omitted, the entire file is returned.
    An `end_line` of 0 or less means "to end of file".

    minItems: 2, maxItems: 2
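
The `view_range` rules can be sketched on an in-memory string. The helper `select_lines` is hypothetical, and the sketch assumes `start_line` is at least 1; the runner's handling of out-of-range values and its output formatting may differ.

```python
from typing import Optional


def select_lines(text: str, view_range: Optional[list[int]] = None) -> str:
    """Hypothetical model of `view_range`: 1-indexed and inclusive."""
    if view_range is None:
        return text  # No range: return the entire file.
    start_line, end_line = view_range
    lines = text.splitlines(keepends=True)
    # An end_line of 0 or less means "to end of file".
    stop = len(lines) if end_line <= 0 else end_line
    # Assumption: start_line is at least 1.
    return "".join(lines[start_line - 1 : stop])
```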

### Beta Managed Agents Agent Toolset20260401 Write Input

- `BetaManagedAgentsAgentToolset20260401WriteInput object`

  Input payload for the `write` tool. Writes the entire file,
  overwriting any existing contents.

  - `content: string`

    Full file contents to write.

  - `file_path: string`

    Path of the file to write.
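
A minimal sketch of the overwrite behavior follows. The helper `apply_write` and the sample payload values are hypothetical.

```python
from pathlib import Path

# Hypothetical sample payload.
write_input = {"file_path": "notes.txt", "content": "final text\n"}


def apply_write(payload: dict) -> None:
    """Hypothetical model of the `write` tool: replaces the whole file."""
    target = Path(payload["file_path"])
    target.write_text(payload["content"])
```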

### Beta Managed Agents Always Allow Policy

- `BetaManagedAgentsAlwaysAllowPolicy object`

  Tool calls are automatically approved without user confirmation.

  - `type: "always_allow"`

### Beta Managed Agents Always Ask Policy

- `BetaManagedAgentsAlwaysAskPolicy object`

  Tool calls require user confirmation before execution.

  - `type: "always_ask"`

### Beta Managed Agents Anthropic Skill

- `BetaManagedAgentsAnthropicSkill object`

  A resolved Anthropic-managed skill.

  - `type: "anthropic"`

  - `skill_id: string`

  - `version: string`

### Beta Managed Agents Anthropic Skill Params

- `BetaManagedAgentsAnthropicSkillParams object`

  An Anthropic-managed skill.

  - `type: "anthropic"`

  - `skill_id: string`

    Identifier of the Anthropic skill (e.g., "xlsx").

    minLength: 1, maxLength: 64

  - `version: optional string or null`

    Version to pin. Defaults to latest if omitted.

    minLength: 1, maxLength: 64
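
A small sketch of building this object follows. The helper `anthropic_skill` is hypothetical, and the version format is not specified here, so any version string passed in is the caller's own.

```python
from typing import Optional


def anthropic_skill(skill_id: str, version: Optional[str] = None) -> dict:
    """Hypothetical helper: build a skill entry, omitting `version` to use the latest."""
    skill = {"type": "anthropic", "skill_id": skill_id}
    if version is not None:
        skill["version"] = version  # Pin to a specific version.
    return skill


latest_xlsx = anthropic_skill("xlsx")
```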

### Beta Managed Agents Auto Policy

- `BetaManagedAgentsAutoPolicy object`

  The server decides each tool call individually. From the tool, its input, and the session content so far, it judges whether the call is safe to execute or high-risk: a safe call evaluates to allow, and a high-risk call evaluates to deny. If the server cannot reach a judgment, the call evaluates to ask or, for some causes, to deny (for example, when the organization is out of credits or has reached a spend limit).

  - `type: "auto"`

### Beta Managed Agents AWS Role Execution Identity

- `BetaManagedAgentsAWSRoleExecutionIdentity object`

  An AWS IAM role principal as returned in API responses.

  - `type: "aws_role"`

  - `role_arn: string`

    The IAM role's ARN.

### Beta Managed Agents AWS Role Execution Identity Params

- `BetaManagedAgentsAWSRoleExecutionIdentityParams object`

  An AWS IAM role principal.

  - `type: "aws_role"`

  - `role_arn: string`

    The IAM role's ARN, e.g. "arn:aws:iam::123456789012:role/my-agent-runner". Maximum 2048 characters.

    maxLength: 2048, pattern: ^arn:aws(-[a-z]+)*:iam::[0-9]{12}:role/[\w+=,.@/-]+$
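
The `role_arn` constraints can be checked before a request is sent. This is a minimal sketch: the helper `aws_role_identity` is hypothetical. It checks only the format, not whether the role exists.

```python
import re

# Pattern copied from the field description.
ROLE_ARN_PATTERN = re.compile(
    r"^arn:aws(-[a-z]+)*:iam::[0-9]{12}:role/[\w+=,.@/-]+$"
)


def aws_role_identity(role_arn: str) -> dict:
    """Hypothetical helper: check the ARN's length and format, then build the object."""
    if len(role_arn) > 2048 or not ROLE_ARN_PATTERN.fullmatch(role_arn):
        raise ValueError("role_arn does not match the documented format")
    return {"type": "aws_role", "role_arn": role_arn}


identity = aws_role_identity("arn:aws:iam::123456789012:role/my-agent-runner")
```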

### Beta Managed Agents Bash Tool Config

- `BetaManagedAgentsBashToolConfig object`

  Configuration for the bash tool.

  - `type: "bash"`

  - `enabled: boolean`

  - `name: "bash"`

  - `permission_policy: BetaManagedAgentsAlwaysAllowPolicy or BetaManagedAgentsAlwaysAskPolicy or BetaManagedAgentsAutoPolicy`

    Permission policy for tool execution.

    - `BetaManagedAgentsAlwaysAllowPolicy object`

      Tool calls are automatically approved without user confirmation.

      - `type: "always_allow"`

    - `BetaManagedAgentsAlwaysAskPolicy object`

      Tool calls require user confirmation before execution.

      - `type: "always_ask"`

    - `BetaManagedAgentsAutoPolicy object`

      The server decides each tool call individually. From the tool, its input, and the session content so far, it judges whether the call is safe to execute or high-risk: a safe call evaluates to allow, and a high-risk call evaluates to deny. If the server cannot reach a judgment, the call evaluates to ask or, for some causes, to deny (for example, when the organization is out of credits or has reached a spend limit).

      - `type: "auto"`

### Beta Managed Agents Bash Tool Config Params

- `BetaManagedAgentsBashToolConfigParams object`

  Configuration override for the bash tool.

  - `type: optional "bash"`

  - `name: "bash"`

    Must be "bash".

  - `enabled: optional boolean or null`

    Whether this tool is enabled and available to Claude. Overrides the default_config setting.

  - `permission_policy: optional BetaManagedAgentsAlwaysAllowPolicy or BetaManagedAgentsAlwaysAskPolicy or BetaManagedAgentsAutoPolicy or null`

    Permission policy for this tool. Controls whether tool calls are auto-approved or require confirmation.

    - `BetaManagedAgentsAlwaysAllowPolicy object`

      Tool calls are automatically approved without user confirmation.

      - `type: "always_allow"`

    - `BetaManagedAgentsAlwaysAskPolicy object`

      Tool calls require user confirmation before execution.

      - `type: "always_ask"`

    - `BetaManagedAgentsAutoPolicy object`

      The server decides each tool call individually. From the tool, its input, and the session content so far, it judges whether the call is safe to execute or high-risk: a safe call evaluates to allow, and a high-risk call evaluates to deny. If the server cannot reach a judgment, the call evaluates to ask or, for some causes, to deny (for example, when the organization is out of credits or has reached a spend limit).

      - `type: "auto"`

### Beta Managed Agents Custom Skill

- `BetaManagedAgentsCustomSkill object`

  A resolved user-created custom skill.

  - `type: "custom"`

  - `skill_id: string`

  - `version: string`

### Beta Managed Agents Custom Skill Params

- `BetaManagedAgentsCustomSkillParams object`

  A user-created custom skill.

  - `type: "custom"`

  - `skill_id: string`

    Tagged ID of the custom skill (e.g., "skill_01XJ5...").

    minLength: 1, maxLength: 64

  - `version: optional string or null`

    Version to pin. Defaults to latest if omitted.

    minLength: 1, maxLength: 64

### Beta Managed Agents Custom Tool

- `BetaManagedAgentsCustomTool object`

  A custom tool as returned in API responses.

  - `type: "custom"`

  - `description: string`

  - `input_schema: BetaManagedAgentsCustomToolInputSchema`

    JSON Schema for custom tool input parameters.

    - `type: "object"`

    - `properties: optional map[unknown] or null`

    - `required: optional array of string or null`

  - `name: string`

  - `permission_policy: optional BetaManagedAgentsAlwaysAllowPolicy or BetaManagedAgentsAlwaysAskPolicy or BetaManagedAgentsAutoPolicy`

    Permission policy for this tool. Can be absent when no policy was set, in which case `always_allow` applies.

    - `BetaManagedAgentsAlwaysAllowPolicy object`

      Tool calls are automatically approved without user confirmation.

      - `type: "always_allow"`

    - `BetaManagedAgentsAlwaysAskPolicy object`

      Tool calls require user confirmation before execution.

      - `type: "always_ask"`

    - `BetaManagedAgentsAutoPolicy object`

      The server decides each tool call individually. From the tool, its input, and the session content so far, it judges whether the call is safe to execute or high-risk: a safe call evaluates to allow, and a high-risk call evaluates to deny. If the server cannot reach a judgment, the call evaluates to ask or, for some causes, to deny (for example, when the organization is out of credits or has reached a spend limit).

      - `type: "auto"`

### Beta Managed Agents Custom Tool Input Schema

- `BetaManagedAgentsCustomToolInputSchema object`

  JSON Schema for custom tool input parameters.

  - `type: "object"`

  - `properties: optional map[unknown] or null`

  - `required: optional array of string or null`

### Beta Managed Agents Custom Tool Params

- `BetaManagedAgentsCustomToolParams object`

  A custom tool that is run by the API client rather than by the agent. Calls reach the client as `agent.custom_tool_use` events, and each event tells the client what to do next. The tool's `permission_policy` sets how the server decides each call: it allows the call (`always_allow`), asks for a `user.tool_confirmation` first (`always_ask`), or judges each call individually and allows it, asks, or denies it (`auto`).

  - `type: "custom"`

  - `description: string`

    Description of what the tool does, shown to the agent to help it decide when to use the tool.

    minLength: 1

  - `input_schema: BetaManagedAgentsCustomToolInputSchema`

    JSON Schema defining the expected input parameters for the tool.

    - `type: "object"`

    - `properties: optional map[unknown] or null`

    - `required: optional array of string or null`

  - `name: string`

    Unique name for the tool. 1-128 characters; letters, digits, underscores, and hyphens.

    minLength: 1, maxLength: 128, pattern: ^[a-zA-Z0-9_-]{1,128}$

  - `permission_policy: optional BetaManagedAgentsAlwaysAllowPolicy or BetaManagedAgentsAlwaysAskPolicy or BetaManagedAgentsAutoPolicy or null`

    Permission policy for this tool, evaluated by the server for each call. The decision appears in `evaluated_permission` on the call's `agent.custom_tool_use` event. On allow, the client runs the tool and sends `user.custom_tool_result`. On ask, the client first answers with a `user.tool_confirmation` naming the event ID and, if it allowed the call, runs the tool and sends `user.custom_tool_result` for the same ID. On deny, the client does not run the tool: the server itself closes the call with an error result, any result the client sends for that ID has no effect, and the agent continues. Defaults to `always_allow`.

    - `BetaManagedAgentsAlwaysAllowPolicy object`

      Tool calls are automatically approved without user confirmation.

      - `type: "always_allow"`

    - `BetaManagedAgentsAlwaysAskPolicy object`

      Tool calls require user confirmation before execution.

      - `type: "always_ask"`

    - `BetaManagedAgentsAutoPolicy object`

      The server decides each tool call individually. Based on the tool, its input, and the session content so far, it judges whether the call is safe to execute or high-risk: a safe call evaluates to allow, and a high-risk call evaluates to deny. If the server cannot reach a judgment, the call evaluates to ask or, for some causes, to deny (for example, when the organization is out of credits or has reached a spend limit).

      - `type: "auto"`
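
The allow, ask, and deny paths of a custom tool call can be sketched as client-side logic. This sketch assumes `evaluated_permission` can be read as one of the strings `"allow"`, `"ask"`, or `"deny"`. The `lookup_order` tool, the event ID, and the `send`, `confirm`, and `run_tool` callbacks are hypothetical stand-ins, and the actual event payload shapes are not modeled.

```python
import re

# Name pattern from the schema; fullmatch anchors both ends.
NAME_PATTERN = re.compile(r"[a-zA-Z0-9_-]{1,128}")

# Hypothetical custom tool definition.
tool = {
    "type": "custom",
    "name": "lookup_order",
    "description": "Look up an order by its ID.",
    "input_schema": {
        "type": "object",
        "properties": {"order_id": {"type": "string"}},
        "required": ["order_id"],
    },
    "permission_policy": {"type": "always_ask"},
}
assert NAME_PATTERN.fullmatch(tool["name"])


def handle_call(event_id, decision, send, confirm, run_tool):
    """Hypothetical handler for one agent.custom_tool_use event.

    Assumption: `decision` is "allow", "ask", or "deny".
    """
    if decision == "deny":
        # The server closes the call itself, so nothing is run or sent.
        return
    if decision == "ask":
        approved = confirm()
        # The confirmation is sent before the tool runs.
        send("user.tool_confirmation", event_id, approved)
        if not approved:
            return
    elif decision != "allow":
        raise ValueError(f"unexpected decision: {decision}")
    send("user.custom_tool_result", event_id, run_tool())


# Record outgoing events in a list instead of calling the API.
sent = []
handle_call(
    "evt_example",  # hypothetical event ID
    "ask",
    send=lambda *event: sent.append(event),
    confirm=lambda: True,
    run_tool=lambda: "shipped",
)
print([event[0] for event in sent])
# ['user.tool_confirmation', 'user.custom_tool_result']
```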

### Beta Managed Agents Edit Tool Config

- `BetaManagedAgentsEditToolConfig object`

  Configuration for the edit tool.

  - `type: "edit"`

  - `enabled: boolean`

  - `name: "edit"`

  - `permission_policy: BetaManagedAgentsAlwaysAllowPolicy or BetaManagedAgentsAlwaysAskPolicy or BetaManagedAgentsAutoPolicy`

    Permission policy for tool execution.

    - `BetaManagedAgentsAlwaysAllowPolicy object`

      Tool calls are automatically approved without user confirmation.

      - `type: "always_allow"`

    - `BetaManagedAgentsAlwaysAskPolicy object`

      Tool calls require user confirmation before execution.

      - `type: "always_ask"`

    - `BetaManagedAgentsAutoPolicy object`

      The server decides each tool call individually. Based on the tool, its input, and the session content so far, it judges whether the call is safe to execute or high-risk: a safe call evaluates to allow, and a high-risk call evaluates to deny. If the server cannot reach a judgment, the call evaluates to ask or, for some causes, to deny (for example, when the organization is out of credits or has reached a spend limit).

      - `type: "auto"`

### Beta Managed Agents Edit Tool Config Params

- `BetaManagedAgentsEditToolConfigParams object`

  Configuration override for the edit tool.

  - `type: optional "edit"`

  - `name: "edit"`

    Must be "edit".

  - `enabled: optional boolean or null`

    Whether this tool is enabled and available to Claude. Overrides the `default_config` setting.

  - `permission_policy: optional BetaManagedAgentsAlwaysAllowPolicy or BetaManagedAgentsAlwaysAskPolicy or BetaManagedAgentsAutoPolicy or null`

    Permission policy for this tool. Controls whether tool calls are auto-approved, require confirmation, or are judged individually by the server.

    - `BetaManagedAgentsAlwaysAllowPolicy object`

      Tool calls are automatically approved without user confirmation.

      - `type: "always_allow"`

    - `BetaManagedAgentsAlwaysAskPolicy object`

      Tool calls require user confirmation before execution.

      - `type: "always_ask"`

    - `BetaManagedAgentsAutoPolicy object`

      The server decides each tool call individually. Based on the tool, its input, and the session content so far, it judges whether the call is safe to execute or high-risk: a safe call evaluates to allow, and a high-risk call evaluates to deny. If the server cannot reach a judgment, the call evaluates to ask or, for some causes, to deny (for example, when the organization is out of credits or has reached a spend limit).

      - `type: "auto"`
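
A minimal sketch of an override that keeps the edit tool enabled but requires confirmation for each call. The `tool_override` helper is hypothetical. The glob and grep overrides have the same shape, with a different `name`.

```python
import json

POLICY_TYPES = {"always_allow", "always_ask", "auto"}


def tool_override(name, enabled=None, policy=None):
    """Hypothetical helper: build an override, leaving unset fields out."""
    override = {"name": name}  # `name` is required; `type` is optional
    if enabled is not None:
        override["enabled"] = enabled
    if policy is not None:
        if policy not in POLICY_TYPES:
            raise ValueError(f"unknown policy: {policy}")
        # A policy is an object with a `type` field, not a bare string.
        override["permission_policy"] = {"type": policy}
    return override


edit_override = tool_override("edit", enabled=True, policy="always_ask")
print(json.dumps(edit_override))
# {"name": "edit", "enabled": true, "permission_policy": {"type": "always_ask"}}
```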

### Beta Managed Agents Effort High

- `BetaManagedAgentsEffortHigh object`

  High effort. Favors reasoning depth.

  - `type: "high"`

### Beta Managed Agents Effort Low

- `BetaManagedAgentsEffortLow object`

  Low effort. Favors latency over reasoning depth.

  - `type: "low"`

### Beta Managed Agents Effort Max

- `BetaManagedAgentsEffortMax object`

  Maximum effort. Favors reasoning depth over latency.

  - `type: "max"`

### Beta Managed Agents Effort Medium

- `BetaManagedAgentsEffortMedium object`

  Medium effort. Balances latency and reasoning depth.

  - `type: "medium"`

### Beta Managed Agents Effort XHigh

- `BetaManagedAgentsEffortXHigh object`

  Extra-high effort. Not all models accept this level.

  - `type: "xhigh"`

### Beta Managed Agents Execution Identity

- `BetaManagedAgentsExecutionIdentity = BetaManagedAgentsAWSRoleExecutionIdentity or BetaManagedAgentsServiceAccountExecutionIdentity`

  Execution principal for runs of this agent as returned in API responses.

  - `BetaManagedAgentsAWSRoleExecutionIdentity object`

    An AWS IAM role principal as returned in API responses.

    - `type: "aws_role"`

    - `role_arn: string`

      The IAM role's ARN.

  - `BetaManagedAgentsServiceAccountExecutionIdentity object`

    The Anthropic-managed service account as returned in API responses.

    - `type: "service_account"`

### Beta Managed Agents Execution Identity Params

- `BetaManagedAgentsExecutionIdentityParams = BetaManagedAgentsAWSRoleExecutionIdentityParams or BetaManagedAgentsServiceAccountExecutionIdentityParams`

  Execution principal for runs of this agent: `service_account` (the default) or `aws_role`.

  - `BetaManagedAgentsAWSRoleExecutionIdentityParams object`

    An AWS IAM role principal.

    - `type: "aws_role"`

    - `role_arn: string`

      The IAM role's ARN, e.g. `arn:aws:iam::123456789012:role/my-agent-runner`. Maximum 2048 characters.

      maxLength: 2048, pattern: ^arn:aws(-[a-z]+)*:iam::[0-9]{12}:role/[\w+=,.@/-]+$

  - `BetaManagedAgentsServiceAccountExecutionIdentityParams object`

    The Anthropic-managed service account, which is the default execution principal. Carries no identifier.

    - `type: "service_account"`
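
A sketch of choosing between the two principals and checking `role_arn` locally against the length limit and pattern listed above. The `execution_identity` helper is hypothetical.

```python
import re

# Pattern from the schema.
ROLE_ARN = re.compile(
    r"arn:aws(-[a-z]+)*:iam::[0-9]{12}:role/[\w+=,.@/-]+"
)


def execution_identity(role_arn=None):
    """Hypothetical helper: build an execution identity object."""
    if role_arn is None:
        # The default principal carries no identifier.
        return {"type": "service_account"}
    if len(role_arn) > 2048 or not ROLE_ARN.fullmatch(role_arn):
        raise ValueError("role_arn does not match the documented format")
    return {"type": "aws_role", "role_arn": role_arn}


identity = execution_identity("arn:aws:iam::123456789012:role/my-agent-runner")
print(identity["type"])  # aws_role
```

A local match only confirms the format; it does not confirm that the role exists.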

### Beta Managed Agents Glob Tool Config

- `BetaManagedAgentsGlobToolConfig object`

  Configuration for the glob tool.

  - `type: "glob"`

  - `enabled: boolean`

  - `name: "glob"`

  - `permission_policy: BetaManagedAgentsAlwaysAllowPolicy or BetaManagedAgentsAlwaysAskPolicy or BetaManagedAgentsAutoPolicy`

    Permission policy for tool execution.

    - `BetaManagedAgentsAlwaysAllowPolicy object`

      Tool calls are automatically approved without user confirmation.

      - `type: "always_allow"`

    - `BetaManagedAgentsAlwaysAskPolicy object`

      Tool calls require user confirmation before execution.

      - `type: "always_ask"`

    - `BetaManagedAgentsAutoPolicy object`

      The server decides each tool call individually. Based on the tool, its input, and the session content so far, it judges whether the call is safe to execute or high-risk: a safe call evaluates to allow, and a high-risk call evaluates to deny. If the server cannot reach a judgment, the call evaluates to ask or, for some causes, to deny (for example, when the organization is out of credits or has reached a spend limit).

      - `type: "auto"`

### Beta Managed Agents Glob Tool Config Params

- `BetaManagedAgentsGlobToolConfigParams object`

  Configuration override for the glob tool.

  - `type: optional "glob"`

  - `name: "glob"`

    Must be "glob".

  - `enabled: optional boolean or null`

    Whether this tool is enabled and available to Claude. Overrides the `default_config` setting.

  - `permission_policy: optional BetaManagedAgentsAlwaysAllowPolicy or BetaManagedAgentsAlwaysAskPolicy or BetaManagedAgentsAutoPolicy or null`

    Permission policy for this tool. Controls whether tool calls are auto-approved, require confirmation, or are judged individually by the server.

    - `BetaManagedAgentsAlwaysAllowPolicy object`

      Tool calls are automatically approved without user confirmation.

      - `type: "always_allow"`

    - `BetaManagedAgentsAlwaysAskPolicy object`

      Tool calls require user confirmation before execution.

      - `type: "always_ask"`

    - `BetaManagedAgentsAutoPolicy object`

      The server decides each tool call individually. Based on the tool, its input, and the session content so far, it judges whether the call is safe to execute or high-risk: a safe call evaluates to allow, and a high-risk call evaluates to deny. If the server cannot reach a judgment, the call evaluates to ask or, for some causes, to deny (for example, when the organization is out of credits or has reached a spend limit).

      - `type: "auto"`

### Beta Managed Agents Grep Tool Config

- `BetaManagedAgentsGrepToolConfig object`

  Configuration for the grep tool.

  - `type: "grep"`

  - `enabled: boolean`

  - `name: "grep"`

  - `permission_policy: BetaManagedAgentsAlwaysAllowPolicy or BetaManagedAgentsAlwaysAskPolicy or BetaManagedAgentsAutoPolicy`

    Permission policy for tool execution.

    - `BetaManagedAgentsAlwaysAllowPolicy object`

      Tool calls are automatically approved without user confirmation.

      - `type: "always_allow"`

    - `BetaManagedAgentsAlwaysAskPolicy object`

      Tool calls require user confirmation before execution.

      - `type: "always_ask"`

    - `BetaManagedAgentsAutoPolicy object`

      The server decides each tool call individually. Based on the tool, its input, and the session content so far, it judges whether the call is safe to execute or high-risk: a safe call evaluates to allow, and a high-risk call evaluates to deny. If the server cannot reach a judgment, the call evaluates to ask or, for some causes, to deny (for example, when the organization is out of credits or has reached a spend limit).

      - `type: "auto"`

### Beta Managed Agents Grep Tool Config Params

- `BetaManagedAgentsGrepToolConfigParams object`

  Configuration override for the grep tool.

  - `type: optional "grep"`

  - `name: "grep"`

    Must be "grep".

  - `enabled: optional boolean or null`

    Whether this tool is enabled and available to Claude. Overrides the `default_config` setting.

  - `permission_policy: optional BetaManagedAgentsAlwaysAllowPolicy or BetaManagedAgentsAlwaysAskPolicy or BetaManagedAgentsAutoPolicy or null`

    Permission policy for this tool. Controls whether tool calls are auto-approved, require confirmation, or are judged individually by the server.

    - `BetaManagedAgentsAlwaysAllowPolicy object`

      Tool calls are automatically approved without user confirmation.

      - `type: "always_allow"`

    - `BetaManagedAgentsAlwaysAskPolicy object`

      Tool calls require user confirmation before execution.

      - `type: "always_ask"`

    - `BetaManagedAgentsAutoPolicy object`

      The server decides each tool call individually. Based on the tool, its input, and the session content so far, it judges whether the call is safe to execute or high-risk: a safe call evaluates to allow, and a high-risk call evaluates to deny. If the server cannot reach a judgment, the call evaluates to ask or, for some causes, to deny (for example, when the organization is out of credits or has reached a spend limit).

      - `type: "auto"`

### Beta Managed Agents MCP Server URL Definition

- `BetaManagedAgentsMCPServerURLDefinition object`

  URL-based MCP server connection as returned in API responses.

  - `type: "url"`

  - `name: string`

  - `url: string`

### Beta Managed Agents MCP Tool Config

- `BetaManagedAgentsMCPToolConfig object`

  Resolved configuration for a specific MCP tool.

  - `enabled: boolean`

  - `name: string`

  - `permission_policy: BetaManagedAgentsAlwaysAllowPolicy or BetaManagedAgentsAlwaysAskPolicy or BetaManagedAgentsAutoPolicy`

    Permission policy for tool execution.

    - `BetaManagedAgentsAlwaysAllowPolicy object`

      Tool calls are automatically approved without user confirmation.

      - `type: "always_allow"`

    - `BetaManagedAgentsAlwaysAskPolicy object`

      Tool calls require user confirmation before execution.

      - `type: "always_ask"`

    - `BetaManagedAgentsAutoPolicy object`

      The server decides each tool call individually. Based on the tool, its input, and the session content so far, it judges whether the call is safe to execute or high-risk: a safe call evaluates to allow, and a high-risk call evaluates to deny. If the server cannot reach a judgment, the call evaluates to ask or, for some causes, to deny (for example, when the organization is out of credits or has reached a spend limit).

      - `type: "auto"`

### Beta Managed Agents MCP Tool Config Params

- `BetaManagedAgentsMCPToolConfigParams object`

  Configuration override for a specific MCP tool.

  - `name: string`

    Name of the MCP tool to configure. 1-128 characters.

    minLength: 1, maxLength: 128

  - `enabled: optional boolean or null`

    Whether this tool is enabled. Overrides the `default_config` setting.

  - `permission_policy: optional BetaManagedAgentsAlwaysAllowPolicy or BetaManagedAgentsAlwaysAskPolicy or BetaManagedAgentsAutoPolicy or null`

    Permission policy for this tool. Overrides the `default_config` setting.

    - `BetaManagedAgentsAlwaysAllowPolicy object`

      Tool calls are automatically approved without user confirmation.

      - `type: "always_allow"`

    - `BetaManagedAgentsAlwaysAskPolicy object`

      Tool calls require user confirmation before execution.

      - `type: "always_ask"`

    - `BetaManagedAgentsAutoPolicy object`

      The server decides each tool call individually. Based on the tool, its input, and the session content so far, it judges whether the call is safe to execute or high-risk: a safe call evaluates to allow, and a high-risk call evaluates to deny. If the server cannot reach a judgment, the call evaluates to ask or, for some causes, to deny (for example, when the organization is out of credits or has reached a spend limit).

      - `type: "auto"`

### Beta Managed Agents MCP Toolset

- `BetaManagedAgentsMCPToolset object`

  - `type: "mcp_toolset"`

  - `configs: array of BetaManagedAgentsMCPToolConfig`

    - `enabled: boolean`

    - `name: string`

    - `permission_policy: BetaManagedAgentsAlwaysAllowPolicy or BetaManagedAgentsAlwaysAskPolicy or BetaManagedAgentsAutoPolicy`

      Permission policy for tool execution.

      - `BetaManagedAgentsAlwaysAllowPolicy object`

        Tool calls are automatically approved without user confirmation.

        - `type: "always_allow"`

      - `BetaManagedAgentsAlwaysAskPolicy object`

        Tool calls require user confirmation before execution.

        - `type: "always_ask"`

      - `BetaManagedAgentsAutoPolicy object`

        The server decides each tool call individually. Based on the tool, its input, and the session content so far, it judges whether the call is safe to execute or high-risk: a safe call evaluates to allow, and a high-risk call evaluates to deny. If the server cannot reach a judgment, the call evaluates to ask or, for some causes, to deny (for example, when the organization is out of credits or has reached a spend limit).

        - `type: "auto"`

  - `default_config: BetaManagedAgentsMCPToolsetDefaultConfig`

    Resolved default configuration for all tools from an MCP server.

    - `enabled: boolean`

    - `permission_policy: BetaManagedAgentsAlwaysAllowPolicy or BetaManagedAgentsAlwaysAskPolicy or BetaManagedAgentsAutoPolicy`

      Permission policy for tool execution.

      - `BetaManagedAgentsAlwaysAllowPolicy object`

        Tool calls are automatically approved without user confirmation.

      - `BetaManagedAgentsAlwaysAskPolicy object`

        Tool calls require user confirmation before execution.

      - `BetaManagedAgentsAutoPolicy object`

        The server decides each tool call individually. Based on the tool, its input, and the session content so far, it judges whether the call is safe to execute or high-risk: a safe call evaluates to allow, and a high-risk call evaluates to deny. If the server cannot reach a judgment, the call evaluates to ask or, for some causes, to deny (for example, when the organization is out of credits or has reached a spend limit).

  - `mcp_server_name: string`

### Beta Managed Agents MCP Toolset Default Config

- `BetaManagedAgentsMCPToolsetDefaultConfig object`

  Resolved default configuration for all tools from an MCP server.

  - `enabled: boolean`

  - `permission_policy: BetaManagedAgentsAlwaysAllowPolicy or BetaManagedAgentsAlwaysAskPolicy or BetaManagedAgentsAutoPolicy`

    Permission policy for tool execution.

    - `BetaManagedAgentsAlwaysAllowPolicy object`

      Tool calls are automatically approved without user confirmation.

      - `type: "always_allow"`

    - `BetaManagedAgentsAlwaysAskPolicy object`

      Tool calls require user confirmation before execution.

      - `type: "always_ask"`

    - `BetaManagedAgentsAutoPolicy object`

      The server decides each tool call individually. Based on the tool, its input, and the session content so far, it judges whether the call is safe to execute or high-risk: a safe call evaluates to allow, and a high-risk call evaluates to deny. If the server cannot reach a judgment, the call evaluates to ask or, for some causes, to deny (for example, when the organization is out of credits or has reached a spend limit).

      - `type: "auto"`

### Beta Managed Agents MCP Toolset Default Config Params

- `BetaManagedAgentsMCPToolsetDefaultConfigParams object`

  Default configuration for all tools from an MCP server.

  - `enabled: optional boolean or null`

    Whether tools are enabled by default. Defaults to `true` if not specified.

  - `permission_policy: optional BetaManagedAgentsAlwaysAllowPolicy or BetaManagedAgentsAlwaysAskPolicy or BetaManagedAgentsAutoPolicy or null`

    Default permission policy for tools from this server.

    - `BetaManagedAgentsAlwaysAllowPolicy object`

      Tool calls are automatically approved without user confirmation.

      - `type: "always_allow"`

    - `BetaManagedAgentsAlwaysAskPolicy object`

      Tool calls require user confirmation before execution.

      - `type: "always_ask"`

    - `BetaManagedAgentsAutoPolicy object`

      The server decides each tool call individually. Based on the tool, its input, and the session content so far, it judges whether the call is safe to execute or high-risk: a safe call evaluates to allow, and a high-risk call evaluates to deny. If the server cannot reach a judgment, the call evaluates to ask or, for some causes, to deny (for example, when the organization is out of credits or has reached a spend limit).

      - `type: "auto"`

### Beta Managed Agents MCP Toolset Params

- `BetaManagedAgentsMCPToolsetParams object`

  Configuration for tools from an MCP server defined in `mcp_servers`.

  - `type: "mcp_toolset"`

  - `mcp_server_name: string`

    Name of the MCP server. Must match a server name from the `mcp_servers` array. 1-255 characters.

    minLength: 1, maxLength: 255

  - `configs: optional array of BetaManagedAgentsMCPToolConfigParams`

    Per-tool configuration overrides.

    - `name: string`

      Name of the MCP tool to configure. 1-128 characters.

      minLength: 1, maxLength: 128

    - `enabled: optional boolean or null`

      Whether this tool is enabled. Overrides the `default_config` setting.

    - `permission_policy: optional BetaManagedAgentsAlwaysAllowPolicy or BetaManagedAgentsAlwaysAskPolicy or BetaManagedAgentsAutoPolicy or null`

      Permission policy for this tool. Overrides the `default_config` setting.

      - `BetaManagedAgentsAlwaysAllowPolicy object`

        Tool calls are automatically approved without user confirmation.

        - `type: "always_allow"`

      - `BetaManagedAgentsAlwaysAskPolicy object`

        Tool calls require user confirmation before execution.

        - `type: "always_ask"`

      - `BetaManagedAgentsAutoPolicy object`

        The server decides each tool call individually. Based on the tool, its input, and the session content so far, it judges whether the call is safe to execute or high-risk: a safe call evaluates to allow, and a high-risk call evaluates to deny. If the server cannot reach a judgment, the call evaluates to ask or, for some causes, to deny (for example, when the organization is out of credits or has reached a spend limit).

        - `type: "auto"`

  - `default_config: optional BetaManagedAgentsMCPToolsetDefaultConfigParams or null`

    Default configuration for all tools from this server.

    - `enabled: optional boolean or null`

      Whether tools are enabled by default. Defaults to `true` if not specified.

    - `permission_policy: optional BetaManagedAgentsAlwaysAllowPolicy or BetaManagedAgentsAlwaysAskPolicy or BetaManagedAgentsAutoPolicy or null`

      Default permission policy for tools from this server.

      - `BetaManagedAgentsAlwaysAllowPolicy object`

        Tool calls are automatically approved without user confirmation.

      - `BetaManagedAgentsAlwaysAskPolicy object`

        Tool calls require user confirmation before execution.

      - `BetaManagedAgentsAutoPolicy object`

        The server decides each tool call individually. Based on the tool, its input, and the session content so far, it judges whether the call is safe to execute or high-risk: a safe call evaluates to allow, and a high-risk call evaluates to deny. If the server cannot reach a judgment, the call evaluates to ask or, for some causes, to deny (for example, when the organization is out of credits or has reached a spend limit).
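
A sketch of how entries in `configs` override `default_config`, modeled locally. The server name, tool names, and `resolve_tool` helper are hypothetical. The server performs the actual resolution.

```python
# Hypothetical toolset: the server and tool names are illustrative only.
toolset = {
    "type": "mcp_toolset",
    "mcp_server_name": "issues",  # must match a name in mcp_servers
    "default_config": {"permission_policy": {"type": "always_ask"}},
    "configs": [
        {"name": "search_issues", "permission_policy": {"type": "always_allow"}},
        {"name": "delete_issue", "enabled": False},
    ],
}


def resolve_tool(toolset, tool_name):
    """Hypothetical helper: merge one tool's override over the defaults."""
    defaults = toolset.get("default_config", {})
    override = next(
        (c for c in toolset.get("configs", []) if c["name"] == tool_name), {}
    )

    def pick(field, fallback):
        # A field set on the tool overrides the default_config setting.
        for source in (override, defaults):
            if field in source:
                return source[field]
        return fallback

    return {
        "name": tool_name,
        "enabled": pick("enabled", True),  # documented default is true
        # No fallback policy is modeled.
        "permission_policy": pick("permission_policy", None),
    }


print(resolve_tool(toolset, "delete_issue")["enabled"])  # False
```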

### Beta Managed Agents Model

- `BetaManagedAgentsModel = "claude-opus-5-6" or "claude-sonnet-5-6" or "claude-fable-5-2" or 15 more or string`

  The model that will power your agent.

  See [models](https://docs.anthropic.com/en/docs/models-overview) for additional details and options.

  - `"claude-opus-5-6"`

    Powerful intelligence for coding, knowledge work, and long-running agents

  - `"claude-sonnet-5-6"`

    Efficient model for coding and agents

  - `"claude-fable-5-2"`

    Built for the most ambitious work in coding, enterprise workflows, and the sciences

  - `"claude-haiku-5-5"`

    Fastest model for high-volume, real-time tasks

  - `"claude-sonnet-5-5"`

    Efficient model for coding and agents

  - `"claude-opus-5-5"`

    Powerful intelligence for coding, knowledge work, and long-running agents

  - `"claude-fable-5-1"`

    Frontier intelligence for ambitious tasks across coding, scientific discovery, and enterprise workflows

  - `"claude-sonnet-5"`

    Efficient model for coding and agents

  - `"claude-fable-5"`

    Next generation of intelligence for the hardest knowledge work and coding problems

  - `"claude-opus-5"`

    Powerful intelligence for long-running agents and coding

  - `"claude-opus-4-8"`

    Powerful intelligence for long-running agents and coding

  - `"claude-opus-4-7"`

    Powerful intelligence for long-running agents and coding

  - `"claude-opus-4-6"`

    Powerful intelligence for long-running agents and coding

  - `"claude-sonnet-4-6"`

    Best combination of speed and intelligence

  - `"claude-haiku-4-5"`

  - `"claude-haiku-4-5-20251001"`

  - `"claude-opus-4-5"`

    **Deprecated**: Will reach end-of-life on January 22, 2027. Please migrate to `claude-opus-5-5`. Visit [model deprecations](https://docs.anthropic.com/en/docs/resources/model-deprecations) for more information.

    Powerful intelligence for long-running agents and coding

  - `"claude-opus-4-5-20251101"`

    **Deprecated**: Will reach end-of-life on January 22, 2027. Please migrate to `claude-opus-5-5`. Visit [model deprecations](https://docs.anthropic.com/en/docs/resources/model-deprecations) for more information.

    Powerful intelligence for long-running agents and coding

  - `string`
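
Because the type also accepts an arbitrary `string`, a client may want to remap only the IDs marked deprecated above and pass every other value through. A minimal sketch follows; the `migrate_model` helper is hypothetical, and the mapping reflects only the deprecation notes in this list.

```python
# Replacements taken from the deprecation notes in this list.
REPLACEMENTS = {
    "claude-opus-4-5": "claude-opus-5-5",
    "claude-opus-4-5-20251101": "claude-opus-5-5",
}


def migrate_model(model_id: str) -> str:
    """Hypothetical helper: swap a deprecated ID, keep any other ID as-is."""
    return REPLACEMENTS.get(model_id, model_id)


print(migrate_model("claude-opus-4-5"))  # claude-opus-5-5
```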

### Beta Managed Agents Model Config

- `BetaManagedAgentsModelConfig object`

  Model identifier and configuration.

  - `id: BetaManagedAgentsModel`

    The model that will power your agent.

    See [models](https://docs.anthropic.com/en/docs/models-overview) for additional details and options.

    - `"claude-opus-5-6"`

      Powerful intelligence for coding, knowledge work, and long-running agents

    - `"claude-sonnet-5-6"`

      Efficient model for coding and agents

    - `"claude-fable-5-2"`

      Built for the most ambitious work in coding, enterprise workflows, and the sciences

    - `"claude-haiku-5-5"`

      Fastest model for high-volume, real-time tasks

    - `"claude-sonnet-5-5"`

      Efficient model for coding and agents

    - `"claude-opus-5-5"`

      Powerful intelligence for coding, knowledge work, and long-running agents

    - `"claude-fable-5-1"`

      Frontier intelligence for ambitious tasks across coding, scientific discovery, and enterprise workflows

    - `"claude-sonnet-5"`

      Efficient model for coding and agents

    - `"claude-fable-5"`

      Next generation of intelligence for the hardest knowledge work and coding problems

    - `"claude-opus-5"`

      Powerful intelligence for long-running agents and coding

    - `"claude-opus-4-8"`

      Powerful intelligence for long-running agents and coding

    - `"claude-opus-4-7"`

      Powerful intelligence for long-running agents and coding

    - `"claude-opus-4-6"`

      Powerful intelligence for long-running agents and coding

    - `"claude-sonnet-4-6"`

      Best combination of speed and intelligence

    - `"claude-haiku-4-5"`

    - `"claude-haiku-4-5-20251001"`

    - `"claude-opus-4-5"`

      **Deprecated**: Will reach end-of-life on January 22, 2027. Please migrate to `claude-opus-5-5`. Visit [model deprecations](https://docs.anthropic.com/en/docs/resources/model-deprecations) for more information.

      Powerful intelligence for long-running agents and coding

    - `"claude-opus-4-5-20251101"`

      **Deprecated**: Will reach end-of-life on January 22, 2027. Please migrate to `claude-opus-5-5`. Visit [model deprecations](https://docs.anthropic.com/en/docs/resources/model-deprecations) for more information.

      Powerful intelligence for long-running agents and coding

    - `string`

  - `effort: optional BetaManagedAgentsEffortLow or BetaManagedAgentsEffortMedium or BetaManagedAgentsEffortHigh or 2 more`

    How hard Claude works on each inference call. One of `low`, `medium`, `high`, `xhigh`, `max`. Always present; resolved to the per-model default at save time when not supplied.

    - `BetaManagedAgentsEffortLow object`

      Low effort. Favors latency over reasoning depth.

      - `type: "low"`

    - `BetaManagedAgentsEffortMedium object`

      Medium effort. Balances latency and reasoning depth.

      - `type: "medium"`

    - `BetaManagedAgentsEffortHigh object`

      High effort. Favors reasoning depth.

      - `type: "high"`

    - `BetaManagedAgentsEffortXHigh object`

      Extra-high effort. Not all models accept this level.

      - `type: "xhigh"`

    - `BetaManagedAgentsEffortMax object`

      Maximum effort. Favors reasoning depth over latency.

      - `type: "max"`

  - `inference_geo: optional string`

    Geographic region for model inference. When unset, requests fall back to the workspace's `default_inference_geo`.

  - `speed: optional "standard" or "fast"`

    Inference speed mode. `fast` provides significantly faster output token generation at premium pricing. Defaults to `standard`. Not all models support `fast`; invalid combinations are rejected at create time.

    - `"standard"`

    - `"fast"`

### Beta Managed Agents Model Config Params

- `BetaManagedAgentsModelConfigParams object`

  Model identifier plus additional settings that control how the model is used.

  - `id: BetaManagedAgentsModel`

    The model that will power your agent.

    See [models](https://docs.anthropic.com/en/docs/models-overview) for additional details and options.

    - `"claude-opus-5-6"`

      Powerful intelligence for coding, knowledge work, and long-running agents

    - `"claude-sonnet-5-6"`

      Efficient model for coding and agents

    - `"claude-fable-5-2"`

      Built for the most ambitious work in coding, enterprise workflows, and the sciences

    - `"claude-haiku-5-5"`

      Fastest model for high-volume, real-time tasks

    - `"claude-sonnet-5-5"`

      Efficient model for coding and agents

    - `"claude-opus-5-5"`

      Powerful intelligence for coding, knowledge work, and long-running agents

    - `"claude-fable-5-1"`

      Frontier intelligence for ambitious tasks across coding, scientific discovery, and enterprise workflows

    - `"claude-sonnet-5"`

      Efficient model for coding and agents

    - `"claude-fable-5"`

      Next generation of intelligence for the hardest knowledge work and coding problems

    - `"claude-opus-5"`

      Powerful intelligence for long-running agents and coding

    - `"claude-opus-4-8"`

      Powerful intelligence for long-running agents and coding

    - `"claude-opus-4-7"`

      Powerful intelligence for long-running agents and coding

    - `"claude-opus-4-6"`

      Powerful intelligence for long-running agents and coding

    - `"claude-sonnet-4-6"`

      Best combination of speed and intelligence

    - `"claude-haiku-4-5"`

    - `"claude-haiku-4-5-20251001"`

    - `"claude-opus-4-5"`

      **Deprecated**: Will reach end-of-life on January 22, 2027. Please migrate to `claude-opus-5-5`. Visit [model deprecations](https://docs.anthropic.com/en/docs/resources/model-deprecations) for more information.

      Powerful intelligence for long-running agents and coding

    - `"claude-opus-4-5-20251101"`

      **Deprecated**: Will reach end-of-life on January 22, 2027. Please migrate to `claude-opus-5-5`. Visit [model deprecations](https://docs.anthropic.com/en/docs/resources/model-deprecations) for more information.

      Powerful intelligence for long-running agents and coding

    - `string`

  - `effort: optional "low" or "medium" or "high" or 2 more or BetaManagedAgentsEffortLow or BetaManagedAgentsEffortMedium or 3 more or null`

    How hard Claude works on each inference call. Accepts a bare level string (`"high"`) or an object (`{"type": "high"}`). On create, an omitted value resolves to the per-model default; on update, omitting it leaves the stored value unchanged.

    - `"low"`

      Low effort. Favors latency over reasoning depth.

    - `"medium"`

      Medium effort. Balances latency and reasoning depth.

    - `"high"`

      High effort. Favors reasoning depth.

    - `"xhigh"`

      Extra-high effort. Not all models accept this level.

    - `"max"`

      Maximum effort. Favors reasoning depth over latency.

    - `BetaManagedAgentsEffortLow object`

      Low effort. Favors latency over reasoning depth.

      - `type: "low"`

    - `BetaManagedAgentsEffortMedium object`

      Medium effort. Balances latency and reasoning depth.

      - `type: "medium"`

    - `BetaManagedAgentsEffortHigh object`

      High effort. Favors reasoning depth.

      - `type: "high"`

    - `BetaManagedAgentsEffortXHigh object`

      Extra-high effort. Not all models accept this level.

      - `type: "xhigh"`

    - `BetaManagedAgentsEffortMax object`

      Maximum effort. Favors reasoning depth over latency.

      - `type: "max"`

  - `inference_geo: optional string or null`

    Geographic region for model inference. When unset, requests fall back to the workspace's `default_inference_geo`. On update, `model` is replaced as a whole object, so omitting `inference_geo` clears it.

  - `speed: optional "standard" or "fast" or null`

    Inference speed mode. `fast` provides significantly faster output token generation at premium pricing. Defaults to `standard`. Not all models support `fast`; invalid combinations are rejected at create time.

    - `"standard"`

    - `"fast"`
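
`effort` and `inference_geo` behave differently when omitted on update, and a local model of those two rules makes the difference concrete. This is a sketch: both helpers and the `"example-geo"` value are hypothetical, and an explicit `null` for `effort` is not modeled.

```python
LEVELS = ("low", "medium", "high", "xhigh", "max")


def normalize_effort(effort):
    """Hypothetical helper: accept "high" or {"type": "high"}."""
    if effort is None:
        raise ValueError("explicit null is not modeled in this sketch")
    level = effort if isinstance(effort, str) else effort["type"]
    if level not in LEVELS:
        raise ValueError(f"unknown effort level: {level}")
    return {"type": level}


def predict_update(stored, params):
    """Hypothetical helper: approximate the stored model after an update."""
    # Whole-object replacement: an omitted inference_geo is dropped.
    result = dict(params)
    if "effort" in params:
        result["effort"] = normalize_effort(params["effort"])
    else:
        # An omitted effort keeps the stored value.
        result["effort"] = stored["effort"]
    return result


stored = {
    "id": "claude-opus-5-5",
    "effort": {"type": "high"},
    "inference_geo": "example-geo",  # hypothetical placeholder region
}
updated = predict_update(stored, {"id": "claude-opus-5-6"})
print(updated)  # {'id': 'claude-opus-5-6', 'effort': {'type': 'high'}}
```

To keep a region across an update, resend `inference_geo` in the `model` object.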

### Beta Managed Agents Multiagent Advisor

- `BetaManagedAgentsMultiagentAdvisor = BetaManagedAgentsMultiagentAdvisorEnabled or BetaManagedAgentsMultiagentAdvisorDisabled`

  Whether the session's primary thread can consult an advisor model.

  - `BetaManagedAgentsMultiagentAdvisorEnabled object`

    The session's primary thread can consult `model` mid-turn.

    - `type: "enabled"`

    - `model: string`

      The advisor model ID.

  - `BetaManagedAgentsMultiagentAdvisorDisabled object`

    The agent has no advisor.

    - `type: "disabled"`

### Beta Managed Agents Multiagent Advisor Disabled

- `BetaManagedAgentsMultiagentAdvisorDisabled object`

  The agent has no advisor.

  - `type: "disabled"`

### Beta Managed Agents Multiagent Advisor Disabled Params

- `BetaManagedAgentsMultiagentAdvisorDisabledParams object`

  The agent has no advisor.

  - `type: "disabled"`

### Beta Managed Agents Multiagent Advisor Enabled

- `BetaManagedAgentsMultiagentAdvisorEnabled object`

  The session's primary thread can consult `model` mid-turn.

  - `type: "enabled"`

  - `model: string`

    The advisor model ID.

### Beta Managed Agents Multiagent Advisor Enabled Params

- `BetaManagedAgentsMultiagentAdvisorEnabledParams object`

  The session's primary thread can consult `model` mid-turn.

  - `type: "enabled"`

  - `model: string`

    A Claude model ID. The model must be permitted as an advisor for this agent's model.

    minLength: 1, maxLength: 256

### Beta Managed Agents Multiagent Advisor Params

- `BetaManagedAgentsMultiagentAdvisorParams = BetaManagedAgentsMultiagentAdvisorEnabledParams or BetaManagedAgentsMultiagentAdvisorDisabledParams`

  Whether the session's primary thread can consult an advisor model.

  - `BetaManagedAgentsMultiagentAdvisorEnabledParams object`

    The session's primary thread can consult `model` mid-turn.

    - `type: "enabled"`

    - `model: string`

      A Claude model ID. The model must be permitted as an advisor for this agent's model.

      minLength: 1, maxLength: 256

  - `BetaManagedAgentsMultiagentAdvisorDisabledParams object`

    The agent has no advisor.

    - `type: "disabled"`
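
The two variants are distinguished by `type`, and only the enabled variant carries `model`. A minimal sketch of building either one follows; the helper name `advisor_params` and the `ADVISOR_MODEL_ID` value are hypothetical.

```python
def advisor_params(model=None):
    """Hypothetical helper: build the enabled or disabled advisor variant."""
    if model is None:
        return {"type": "disabled"}
    # Mirrors the documented minLength (1) and maxLength (256).
    if not 1 <= len(model) <= 256:
        raise ValueError("model must be 1 to 256 characters")
    return {"type": "enabled", "model": model}


enabled = advisor_params("ADVISOR_MODEL_ID")  # placeholder, not a real model ID
disabled = advisor_params()
```

This sketch does not check whether the model is permitted as an advisor for the agent's model.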

### Beta Managed Agents Multiagent Coordinator

- `BetaManagedAgentsMultiagentCoordinator object`

  Resolved coordinator topology with a concrete agent roster.

  - `type: "coordinator"`

  - `agents: array of BetaManagedAgentsAgentReference or BetaManagedAgentsAdvisor`

    Agents the coordinator may spawn as session threads, each resolved to a specific version.

    - `BetaManagedAgentsAgentReference object`

      A resolved agent reference with a concrete version.

      - `type: "agent"`

      - `id: string`

      - `version: number`

        format: int32

    - `BetaManagedAgentsAdvisor object`

      Platform advisor roster entry: a model the session's primary thread may consult mid-turn.

      - `type: "advisor"`

      - `model: string`

        The advisor model ID.

### Beta Managed Agents Multiagent Coordinator Params

- `BetaManagedAgentsMultiagentCoordinatorParams object`

  A coordinator topology: the session's primary thread orchestrates work by spawning session threads, each running an agent drawn from the `agents` roster. Using `multiagent_20261001` instead of `coordinator` is recommended.

  - `type: "coordinator"`

  - `agents: array of BetaManagedAgentsMultiagentRosterEntryParams`

    Agents the coordinator may spawn as session threads. Must contain 1 to 20 entries. Each entry is an agent ID string, an `agent` reference with an `id` and optional `version`, `{"type":"self"}` to allow recursive self-invocation, or an `advisor` entry. Entries must reference distinct agents (after resolving `self` and string forms), with at most one `self`. Referenced agents must exist, must not be archived, and must not themselves have `multiagent` set (depth limit 1).

    - `string`

    - `BetaManagedAgentsAgentParams object`

      Specification for an agent. Provide a specific `version`, or use the short form `agent="agent_id"` for the most recent version.

      - `type: "agent"`

      - `id: string`

        The `agent` ID.

        minLength: 1, maxLength: 128

      - `version: optional number`

        The specific `agent` version to use. Omit to use the latest version. Must be at least 1 if specified.

        format: int32

    - `BetaManagedAgentsMultiagentSelfParams object`

      Sentinel roster entry meaning "the agent that owns this configuration". Resolved server-side to a concrete agent reference.

      - `type: "self"`

    - `BetaManagedAgentsAdvisorParams object`

      Platform advisor roster entry: a model the session's primary thread may consult mid-turn. At most one per roster; the entry occupies the roster name `anthropic.advisor`.

      - `type: "advisor"`

      - `model: string`

        A Claude model ID. The model must be permitted as an advisor for this agent's model.

        minLength: 1, maxLength: 256
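
Several of the roster rules can be checked before sending a request. The sketch below is one way to do that. The function name and all IDs are hypothetical.

```python
def check_roster(agents, owner_id):
    """Hypothetical client-side check of a coordinator `agents` roster."""
    if not 1 <= len(agents) <= 20:
        raise ValueError("roster must have 1 to 20 entries")
    seen = set()
    advisors = 0
    for entry in agents:
        if isinstance(entry, str):
            agent_id = entry
        elif entry["type"] == "agent":
            agent_id = entry["id"]
        elif entry["type"] == "self":
            # A second `self` resolves to the same ID and fails as a duplicate.
            agent_id = owner_id
        elif entry["type"] == "advisor":
            advisors += 1
            continue
        else:
            raise ValueError(f"unknown entry type: {entry['type']!r}")
        # Entries must reference distinct agents after resolving `self` and string forms.
        if agent_id in seen:
            raise ValueError(f"duplicate agent: {agent_id}")
        seen.add(agent_id)
    if advisors > 1:
        raise ValueError("at most one advisor per roster")
    return seen


# Placeholder IDs covering each entry form.
roster = [
    "AGENT_ID_A",
    {"type": "agent", "id": "AGENT_ID_B", "version": 2},
    {"type": "self"},
    {"type": "advisor", "model": "ADVISOR_MODEL_ID"},
]
resolved_ids = check_roster(roster, owner_id="OWNER_AGENT_ID")
```

The existence, archival, and depth-limit rules depend on the referenced agents themselves, so this check leaves them out.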

### Beta Managed Agents Multiagent Inline Agents

- `BetaManagedAgentsMultiagentInlineAgents = BetaManagedAgentsMultiagentInlineAgentsEnabled or BetaManagedAgentsMultiagentInlineAgentsDisabled`

  Whether the agent can define inline agents. An inline agent is one the agent defines itself, either in a workflow run's plan or when it spawns a session thread; it is not saved.

  - `BetaManagedAgentsMultiagentInlineAgentsEnabled object`

    The agent can define inline agents.

    - `type: "enabled"`

  - `BetaManagedAgentsMultiagentInlineAgentsDisabled object`

    The agent cannot define inline agents.

    - `type: "disabled"`

### Beta Managed Agents Multiagent Inline Agents Disabled

- `BetaManagedAgentsMultiagentInlineAgentsDisabled object`

  The agent cannot define inline agents.

  - `type: "disabled"`

### Beta Managed Agents Multiagent Inline Agents Disabled Params

- `BetaManagedAgentsMultiagentInlineAgentsDisabledParams object`

  The agent cannot define inline agents.

  - `type: "disabled"`

### Beta Managed Agents Multiagent Inline Agents Enabled

- `BetaManagedAgentsMultiagentInlineAgentsEnabled object`

  The agent can define inline agents.

  - `type: "enabled"`

### Beta Managed Agents Multiagent Inline Agents Enabled Params

- `BetaManagedAgentsMultiagentInlineAgentsEnabledParams object`

  The agent can define inline agents.

  - `type: "enabled"`

### Beta Managed Agents Multiagent Inline Agents Params

- `BetaManagedAgentsMultiagentInlineAgentsParams = BetaManagedAgentsMultiagentInlineAgentsEnabledParams or BetaManagedAgentsMultiagentInlineAgentsDisabledParams`

  Whether the agent can define inline agents. An inline agent is one the agent defines itself, either in a workflow run's plan or when it spawns a session thread; it is not saved.

  - `BetaManagedAgentsMultiagentInlineAgentsEnabledParams object`

    The agent can define inline agents.

    - `type: "enabled"`

  - `BetaManagedAgentsMultiagentInlineAgentsDisabledParams object`

    The agent cannot define inline agents.

    - `type: "disabled"`

### Beta Managed Agents Multiagent Predefined Agent Params

- `BetaManagedAgentsMultiagentPredefinedAgentParams = string or BetaManagedAgentsAgentParams or BetaManagedAgentsMultiagentSelfParams`

  One agent in a `predefined_agents` list: an agent ID string, an `agent` reference with an optional `version`, or `self` for the agent that owns this configuration.

  - `string`

  - `BetaManagedAgentsAgentParams object`

    Specification for an agent. Provide a specific `version`, or use the short form `agent="agent_id"` for the most recent version.

    - `type: "agent"`

    - `id: string`

      The `agent` ID.

      minLength: 1, maxLength: 128

    - `version: optional number`

      The specific `agent` version to use. Omit to use the latest version. Must be at least 1 if specified.

      format: int32

  - `BetaManagedAgentsMultiagentSelfParams object`

    Sentinel roster entry meaning "the agent that owns this configuration". Resolved server-side to a concrete agent reference.

    - `type: "self"`
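
Code that inspects a `predefined_agents` list is simpler when every entry has one shape. This is a minimal sketch that converts the three forms to objects, assuming a bare ID string is equivalent to an `agent` reference with no `version`. The helper name and the IDs are hypothetical.

```python
def to_object_form(entry):
    """Hypothetical helper: return the object form of one list entry."""
    if isinstance(entry, str):
        # Assumption: a bare ID equals an agent reference without `version`.
        entry = {"type": "agent", "id": entry}
    if entry["type"] == "self":
        return {"type": "self"}
    if not 1 <= len(entry["id"]) <= 128:
        raise ValueError("id must be 1 to 128 characters")
    # An omitted version means the latest one, so only check it when present.
    if "version" in entry and entry["version"] < 1:
        raise ValueError("version must be at least 1")
    return dict(entry)


# Placeholder IDs, one entry per accepted form.
entries = [
    "AGENT_ID_A",
    {"type": "agent", "id": "AGENT_ID_B", "version": 3},
    {"type": "self"},
]
normalized = [to_object_form(entry) for entry in entries]
```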

### Beta Managed Agents Multiagent Self Params

- `BetaManagedAgentsMultiagentSelfParams object`

  Sentinel roster entry meaning "the agent that owns this configuration". Resolved server-side to a concrete agent reference.

  - `type: "self"`

### Beta Managed Agents Multiagent Subagents

- `BetaManagedAgentsMultiagentSubagents = BetaManagedAgentsMultiagentSubagentsEnabled or BetaManagedAgentsMultiagentSubagentsDisabled`

  Whether the agent can spawn session threads.

  - `BetaManagedAgentsMultiagentSubagentsEnabled object`

    The agent can spawn session threads.

    - `type: "enabled"`

    - `inline_agents: BetaManagedAgentsMultiagentInlineAgents`

      Whether the agent can define inline agents, which are not saved, when it spawns session threads.

      - `BetaManagedAgentsMultiagentInlineAgentsEnabled object`

        The agent can define inline agents.

        - `type: "enabled"`

      - `BetaManagedAgentsMultiagentInlineAgentsDisabled object`

        The agent cannot define inline agents.

        - `type: "disabled"`

    - `predefined_agents: array of BetaManagedAgentsAgentReference`

      Predefined (saved) agents that this agent can spawn as session threads, each resolved to a specific version.

      - `type: "agent"`

      - `id: string`

      - `version: number`

        format: int32

  - `BetaManagedAgentsMultiagentSubagentsDisabled object`

    The agent cannot spawn session threads.

    - `type: "disabled"`

### Beta Managed Agents Multiagent Subagents Disabled

- `BetaManagedAgentsMultiagentSubagentsDisabled object`

  The agent cannot spawn session threads.

  - `type: "disabled"`

### Beta Managed Agents Multiagent Subagents Disabled Params

- `BetaManagedAgentsMultiagentSubagentsDisabledParams object`

  The agent cannot spawn session threads.

  - `type: "disabled"`

### Beta Managed Agents Multiagent Subagents Enabled

- `BetaManagedAgentsMultiagentSubagentsEnabled object`

  The agent can spawn session threads.

  - `type: "enabled"`

  - `inline_agents: BetaManagedAgentsMultiagentInlineAgents`

    Whether the agent can define inline agents, which are not saved, when it spawns session threads.

    - `BetaManagedAgentsMultiagentInlineAgentsEnabled object`

      The agent can define inline agents.

      - `type: "enabled"`

    - `BetaManagedAgentsMultiagentInlineAgentsDisabled object`

      The agent cannot define inline agents.

      - `type: "disabled"`

  - `predefined_agents: array of BetaManagedAgentsAgentReference`

    Predefined (saved) agents that this agent can spawn as session threads, each resolved to a specific version.

    - `type: "agent"`

    - `id: string`

    - `version: number`

      format: int32

### Beta Managed Agents Multiagent Subagents Enabled Params

- `BetaManagedAgentsMultiagentSubagentsEnabledParams object`

  The agent can spawn session threads. Each thread runs either a predefined agent (a saved agent listed in `predefined_agents`) or an inline agent (defined by the agent when it spawns the thread, and not saved). If `inline_agents` is disabled, `predefined_agents` must name at least one agent.

  - `type: "enabled"`

  - `inline_agents: optional BetaManagedAgentsMultiagentInlineAgentsParams or null`

    Whether the agent can define inline agents when it spawns session threads. Defaults to enabled.

    - `BetaManagedAgentsMultiagentInlineAgentsEnabledParams object`

      The agent can define inline agents.

      - `type: "enabled"`

    - `BetaManagedAgentsMultiagentInlineAgentsDisabledParams object`

      The agent cannot define inline agents.

      - `type: "disabled"`

  - `predefined_agents: optional array of BetaManagedAgentsMultiagentPredefinedAgentParams or null`

    Predefined agents that this agent can spawn as session threads. At most 20. Defaults to `null`; `null` and an empty list both mean no predefined agents. This list is separate from `workflows.predefined_agents`: an agent in one list is not added to the other.

    - `string`

    - `BetaManagedAgentsAgentParams object`

      Specification for an agent. Provide a specific `version`, or use the short form `agent="agent_id"` for the most recent version.

      - `type: "agent"`

      - `id: string`

        The `agent` ID.

        minLength: 1, maxLength: 128

      - `version: optional number`

        The specific `agent` version to use. Omit to use the latest version. Must be at least 1 if specified.

        format: int32

    - `BetaManagedAgentsMultiagentSelfParams object`

      Sentinel roster entry meaning "the agent that owns this configuration". Resolved server-side to a concrete agent reference.

      - `type: "self"`
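
The two optional fields are linked: disabling `inline_agents` makes a non-empty `predefined_agents` list mandatory. A minimal sketch of a builder that enforces this rule and the 20-agent limit follows; the function name, its `inline` parameter, and the agent ID are hypothetical.

```python
def subagents_enabled(predefined_agents=None, inline=True):
    """Hypothetical builder for the enabled `subagents` variant."""
    # None and an empty list both mean "no predefined agents".
    agents = list(predefined_agents or [])
    if len(agents) > 20:
        raise ValueError("at most 20 predefined agents")
    if not inline and not agents:
        raise ValueError("predefined_agents is required when inline_agents is disabled")
    return {
        "type": "enabled",
        "inline_agents": {"type": "enabled" if inline else "disabled"},
        "predefined_agents": agents,
    }


# Restrict spawning to one saved agent (placeholder ID).
restricted = subagents_enabled(["AGENT_ID_A"], inline=False)
```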

### Beta Managed Agents Multiagent Subagents Params

- `BetaManagedAgentsMultiagentSubagentsParams = BetaManagedAgentsMultiagentSubagentsEnabledParams or BetaManagedAgentsMultiagentSubagentsDisabledParams`

  Whether the agent can spawn session threads.

  - `BetaManagedAgentsMultiagentSubagentsEnabledParams object`

    The agent can spawn session threads. Each thread runs either a predefined agent (a saved agent listed in `predefined_agents`) or an inline agent (defined by the agent when it spawns the thread, and not saved). If `inline_agents` is disabled, `predefined_agents` must name at least one agent.

    - `type: "enabled"`

    - `inline_agents: optional BetaManagedAgentsMultiagentInlineAgentsParams or null`

      Whether the agent can define inline agents when it spawns session threads. Defaults to enabled.

      - `BetaManagedAgentsMultiagentInlineAgentsEnabledParams object`

        The agent can define inline agents.

        - `type: "enabled"`

      - `BetaManagedAgentsMultiagentInlineAgentsDisabledParams object`

        The agent cannot define inline agents.

        - `type: "disabled"`

    - `predefined_agents: optional array of BetaManagedAgentsMultiagentPredefinedAgentParams or null`

      Predefined agents that this agent can spawn as session threads. At most 20. Defaults to `null`; `null` and an empty list both mean no predefined agents. This list is separate from `workflows.predefined_agents`: an agent in one list is not added to the other.

      - `string`

      - `BetaManagedAgentsAgentParams object`

        Specification for an agent. Provide a specific `version`, or use the short form `agent="agent_id"` for the most recent version.

        - `type: "agent"`

        - `id: string`

          The `agent` ID.

          minLength: 1, maxLength: 128

        - `version: optional number`

          The specific `agent` version to use. Omit to use the latest version. Must be at least 1 if specified.

          format: int32

      - `BetaManagedAgentsMultiagentSelfParams object`

        Sentinel roster entry meaning "the agent that owns this configuration". Resolved server-side to a concrete agent reference.

        - `type: "self"`

  - `BetaManagedAgentsMultiagentSubagentsDisabledParams object`

    The agent cannot spawn session threads.

    - `type: "disabled"`

### Beta Managed Agents Multiagent Workflows

- `BetaManagedAgentsMultiagentWorkflows = BetaManagedAgentsMultiagentWorkflowsEnabled or BetaManagedAgentsMultiagentWorkflowsDisabled`

  Whether the agent can start workflow runs.

  - `BetaManagedAgentsMultiagentWorkflowsEnabled object`

    The agent can start workflow runs.

    - `type: "enabled"`

    - `inline_agents: BetaManagedAgentsMultiagentInlineAgents`

      Whether a run's plan can define inline agents, which are not saved.

      - `BetaManagedAgentsMultiagentInlineAgentsEnabled object`

        The agent can define inline agents.

        - `type: "enabled"`

      - `BetaManagedAgentsMultiagentInlineAgentsDisabled object`

        The agent cannot define inline agents.

        - `type: "disabled"`

    - `predefined_agents: array of BetaManagedAgentsAgentReference`

      Predefined (saved) agents that a run's plan can use, each resolved to a specific version.

      - `type: "agent"`

      - `id: string`

      - `version: number`

        format: int32

  - `BetaManagedAgentsMultiagentWorkflowsDisabled object`

    The agent cannot start workflow runs.

    - `type: "disabled"`

### Beta Managed Agents Multiagent Workflows Disabled

- `BetaManagedAgentsMultiagentWorkflowsDisabled object`

  The agent cannot start workflow runs.

  - `type: "disabled"`

### Beta Managed Agents Multiagent Workflows Disabled Params

- `BetaManagedAgentsMultiagentWorkflowsDisabledParams object`

  The agent cannot start workflow runs.

  - `type: "disabled"`

### Beta Managed Agents Multiagent Workflows Enabled

- `BetaManagedAgentsMultiagentWorkflowsEnabled object`

  The agent can start workflow runs.

  - `type: "enabled"`

  - `inline_agents: BetaManagedAgentsMultiagentInlineAgents`

    Whether a run's plan can define inline agents, which are not saved.

    - `BetaManagedAgentsMultiagentInlineAgentsEnabled object`

      The agent can define inline agents.

      - `type: "enabled"`

    - `BetaManagedAgentsMultiagentInlineAgentsDisabled object`

      The agent cannot define inline agents.

      - `type: "disabled"`

  - `predefined_agents: array of BetaManagedAgentsAgentReference`

    Predefined (saved) agents that a run's plan can use, each resolved to a specific version.

    - `type: "agent"`

    - `id: string`

    - `version: number`

      format: int32

### Beta Managed Agents Multiagent Workflows Enabled Params

- `BetaManagedAgentsMultiagentWorkflowsEnabledParams object`

  The agent can start workflow runs. Each run follows a plan, which is a program that the agent writes. A plan can use predefined agents (the saved agents listed in `predefined_agents`) and inline agents (defined in the plan itself, and not saved). If `inline_agents` is disabled, `predefined_agents` must name at least one agent.

  - `type: "enabled"`

  - `inline_agents: optional BetaManagedAgentsMultiagentInlineAgentsParams or null`

    Whether a run's plan can define inline agents. Defaults to enabled.

    - `BetaManagedAgentsMultiagentInlineAgentsEnabledParams object`

      The agent can define inline agents.

      - `type: "enabled"`

    - `BetaManagedAgentsMultiagentInlineAgentsDisabledParams object`

      The agent cannot define inline agents.

      - `type: "disabled"`

  - `predefined_agents: optional array of BetaManagedAgentsMultiagentPredefinedAgentParams or null`

    Predefined agents that a run's plan can use. At most 20. Defaults to `null`; `null` and an empty list both mean no predefined agents. This list is separate from `subagents.predefined_agents`: an agent in one list is not added to the other.

    - `string`

    - `BetaManagedAgentsAgentParams object`

      Specification for an agent. Provide a specific `version`, or use the short form `agent="agent_id"` for the most recent version.

      - `type: "agent"`

      - `id: string`

        The `agent` ID.

        minLength: 1, maxLength: 128

      - `version: optional number`

        The specific `agent` version to use. Omit to use the latest version. Must be at least 1 if specified.

        format: int32

    - `BetaManagedAgentsMultiagentSelfParams object`

      Sentinel roster entry meaning "the agent that owns this configuration". Resolved server-side to a concrete agent reference.

      - `type: "self"`
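
Because the `workflows` and `subagents` lists are separate, an agent meant for both uses has to appear in both. The sketch below illustrates this with hypothetical agent IDs: `AGENT_ID_A` is listed twice, while `AGENT_ID_B` is available to workflow plans only.

```python
import json

# Placeholder IDs, not real agents.
shared = {"type": "agent", "id": "AGENT_ID_A", "version": 1}

workflows = {
    "type": "enabled",
    # With inline agents disabled, the list below must not be empty.
    "inline_agents": {"type": "disabled"},
    "predefined_agents": [shared, "AGENT_ID_B"],
}

subagents = {
    "type": "enabled",
    # Listed again: membership in workflows.predefined_agents does not carry over.
    "predefined_agents": [shared],
}

body = json.dumps(
    {
        "multiagent": {
            "type": "multiagent_20261001",
            "workflows": workflows,
            "subagents": subagents,
        }
    }
)
```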

### Beta Managed Agents Multiagent Workflows Params

- `BetaManagedAgentsMultiagentWorkflowsParams = BetaManagedAgentsMultiagentWorkflowsEnabledParams or BetaManagedAgentsMultiagentWorkflowsDisabledParams`

  Whether the agent can start workflow runs.

  - `BetaManagedAgentsMultiagentWorkflowsEnabledParams object`

    The agent can start workflow runs. Each run follows a plan, which is a program that the agent writes. A plan can use predefined agents (the saved agents listed in `predefined_agents`) and inline agents (defined in the plan itself, and not saved). If `inline_agents` is disabled, `predefined_agents` must name at least one agent.

    - `type: "enabled"`

    - `inline_agents: optional BetaManagedAgentsMultiagentInlineAgentsParams or null`

      Whether a run's plan can define inline agents. Defaults to enabled.

      - `BetaManagedAgentsMultiagentInlineAgentsEnabledParams object`

        The agent can define inline agents.

        - `type: "enabled"`

      - `BetaManagedAgentsMultiagentInlineAgentsDisabledParams object`

        The agent cannot define inline agents.

        - `type: "disabled"`

    - `predefined_agents: optional array of BetaManagedAgentsMultiagentPredefinedAgentParams or null`

      Predefined agents that a run's plan can use. At most 20. Defaults to `null`; `null` and an empty list both mean no predefined agents. This list is separate from `subagents.predefined_agents`: an agent in one list is not added to the other.

      - `string`

      - `BetaManagedAgentsAgentParams object`

        Specification for an agent. Provide a specific `version`, or use the short form `agent="agent_id"` for the most recent version.

        - `type: "agent"`

        - `id: string`

          The `agent` ID.

          minLength: 1, maxLength: 128

        - `version: optional number`

          The specific `agent` version to use. Omit to use the latest version. Must be at least 1 if specified.

          format: int32

      - `BetaManagedAgentsMultiagentSelfParams object`

        Sentinel roster entry meaning "the agent that owns this configuration". Resolved server-side to a concrete agent reference.

        - `type: "self"`

  - `BetaManagedAgentsMultiagentWorkflowsDisabledParams object`

    The agent cannot start workflow runs.

    - `type: "disabled"`

### Beta Managed Agents Multiagent20261001

- `BetaManagedAgentsMultiagent20261001 object`

  Resolved multiagent configuration with three members (`advisor`, `subagents`, and `workflows`), each enabled or disabled independently.

  - `type: "multiagent_20261001"`

  - `advisor: BetaManagedAgentsMultiagentAdvisor`

    Whether the session's primary thread can consult an advisor model.

    - `BetaManagedAgentsMultiagentAdvisorEnabled object`

      The session's primary thread can consult `model` mid-turn.

      - `type: "enabled"`

      - `model: string`

        The advisor model ID.

    - `BetaManagedAgentsMultiagentAdvisorDisabled object`

      The agent has no advisor.

      - `type: "disabled"`

  - `subagents: BetaManagedAgentsMultiagentSubagents`

    Whether the agent can spawn session threads.

    - `BetaManagedAgentsMultiagentSubagentsEnabled object`

      The agent can spawn session threads.

      - `type: "enabled"`

      - `inline_agents: BetaManagedAgentsMultiagentInlineAgents`

        Whether the agent can define inline agents, which are not saved, when it spawns session threads.

        - `BetaManagedAgentsMultiagentInlineAgentsEnabled object`

          The agent can define inline agents.

          - `type: "enabled"`

        - `BetaManagedAgentsMultiagentInlineAgentsDisabled object`

          The agent cannot define inline agents.

          - `type: "disabled"`

      - `predefined_agents: array of BetaManagedAgentsAgentReference`

        Predefined (saved) agents that this agent can spawn as session threads, each resolved to a specific version.

        - `type: "agent"`

        - `id: string`

        - `version: number`

          format: int32

    - `BetaManagedAgentsMultiagentSubagentsDisabled object`

      The agent cannot spawn session threads.

      - `type: "disabled"`

  - `workflows: BetaManagedAgentsMultiagentWorkflows`

    Whether the agent can start workflow runs.

    - `BetaManagedAgentsMultiagentWorkflowsEnabled object`

      The agent can start workflow runs.

      - `type: "enabled"`

      - `inline_agents: BetaManagedAgentsMultiagentInlineAgents`

        Whether a run's plan can define inline agents, which are not saved.

      - `predefined_agents: array of BetaManagedAgentsAgentReference`

        Predefined (saved) agents that a run's plan can use, each resolved to a specific version.

        - `type: "agent"`

        - `id: string`

        - `version: number`

          format: int32

    - `BetaManagedAgentsMultiagentWorkflowsDisabled object`

      The agent cannot start workflow runs.

      - `type: "disabled"`
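
In the resolved form, every predefined agent carries a concrete `version`, and disabled members carry only `type`. A minimal sketch of reading the pinned versions from such an object follows; the helper name and the sample object are hypothetical and follow the shape documented above.

```python
def pinned_agents(multiagent):
    """Hypothetical helper: map each enabled member to its (id, version) pairs."""
    pinned = {}
    for member in ("subagents", "workflows"):
        config = multiagent[member]
        # Disabled members have no predefined_agents key, so check type first.
        if config["type"] == "enabled":
            pinned[member] = [
                (ref["id"], ref["version"]) for ref in config["predefined_agents"]
            ]
    return pinned


# Hypothetical sample, not real API output.
resolved = {
    "type": "multiagent_20261001",
    "advisor": {"type": "disabled"},
    "subagents": {
        "type": "enabled",
        "inline_agents": {"type": "enabled"},
        "predefined_agents": [{"type": "agent", "id": "AGENT_ID_A", "version": 4}],
    },
    "workflows": {"type": "disabled"},
}
pinned = pinned_agents(resolved)
```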

### Beta Managed Agents Multiagent20261001 Params

- `BetaManagedAgentsMultiagent20261001Params object`

  Multiagent configuration with three members (`advisor`, `subagents`, and `workflows`), each enabled or disabled independently.

  On update, if the agent's stored `multiagent` also has type `multiagent_20261001`, this configuration is merged into the stored one level by level instead of replacing it. A key that the update omits keeps its stored value. A key sent as `null` takes its default, on create as well as on update, so `"workflows": null` enables workflows. An object sent with a `type` different from the stored one replaces the stored object, and any keys it omits take their defaults. A `predefined_agents` list that is sent replaces the stored list.

  Every object that is sent must include its `type`, and an enabled `advisor` must include its `model`. Other validation applies to the merged result.

  - `type: "multiagent_20261001"`

  - `advisor: optional BetaManagedAgentsMultiagentAdvisorParams or null`

    Whether the session's primary thread can consult an advisor model. Defaults to disabled.

    - `BetaManagedAgentsMultiagentAdvisorEnabledParams object`

      The session's primary thread can consult `model` mid-turn.

      - `type: "enabled"`

      - `model: string`

        A Claude model ID. The model must be permitted as an advisor for this agent's model.

        minLength: 1, maxLength: 256

    - `BetaManagedAgentsMultiagentAdvisorDisabledParams object`

      The agent has no advisor.

      - `type: "disabled"`

  - `subagents: optional BetaManagedAgentsMultiagentSubagentsParams or null`

    Whether the agent can spawn session threads. Defaults to enabled.

    - `BetaManagedAgentsMultiagentSubagentsEnabledParams object`

      The agent can spawn session threads. Each thread runs either a predefined agent (a saved agent listed in `predefined_agents`) or an inline agent (defined by the agent when it spawns the thread, and not saved). If `inline_agents` is disabled, `predefined_agents` must name at least one agent.

      - `type: "enabled"`

      - `inline_agents: optional BetaManagedAgentsMultiagentInlineAgentsParams or null`

        Whether the agent can define inline agents when it spawns session threads. Defaults to enabled.

        - `BetaManagedAgentsMultiagentInlineAgentsEnabledParams object`

          The agent can define inline agents.

          - `type: "enabled"`

        - `BetaManagedAgentsMultiagentInlineAgentsDisabledParams object`

          The agent cannot define inline agents.

          - `type: "disabled"`

      - `predefined_agents: optional array of BetaManagedAgentsMultiagentPredefinedAgentParams or null`

        Predefined agents that this agent can spawn as session threads. At most 20. Defaults to `null`; `null` and an empty list both mean no predefined agents. This list is separate from `workflows.predefined_agents`: an agent in one list is not added to the other.

        - `string`

        - `BetaManagedAgentsAgentParams object`

          Specification for an agent. Provide a specific `version`, or use the short form `agent="agent_id"` for the most recent version.

          - `type: "agent"`

          - `id: string`

            The `agent` ID.

            minLength: 1, maxLength: 128

          - `version: optional number`

            The specific `agent` version to use. Omit to use the latest version. Must be at least 1 if specified.

            format: int32

        - `BetaManagedAgentsMultiagentSelfParams object`

          Sentinel roster entry meaning "the agent that owns this configuration". Resolved server-side to a concrete agent reference.

          - `type: "self"`

    - `BetaManagedAgentsMultiagentSubagentsDisabledParams object`

      The agent cannot spawn session threads.

      - `type: "disabled"`

  - `workflows: optional BetaManagedAgentsMultiagentWorkflowsParams or null`

    Whether the agent can start workflow runs. Defaults to enabled.

    - `BetaManagedAgentsMultiagentWorkflowsEnabledParams object`

      The agent can start workflow runs. Each run follows a plan, which is a program that the agent writes. A plan can use predefined agents (the saved agents listed in `predefined_agents`) and inline agents (defined in the plan itself, and not saved). If `inline_agents` is disabled, `predefined_agents` must name at least one agent.

      - `type: "enabled"`

      - `inline_agents: optional BetaManagedAgentsMultiagentInlineAgentsParams or null`

        Whether a run's plan can define inline agents. Defaults to enabled.

      - `predefined_agents: optional array of BetaManagedAgentsMultiagentPredefinedAgentParams or null`

        Predefined agents that a run's plan can use. At most 20. Defaults to `null`; `null` and an empty list both mean no predefined agents. This list is separate from `subagents.predefined_agents`: an agent in one list is not added to the other.

        - `string`

        - `BetaManagedAgentsAgentParams object`

          Specification for an agent. Provide a specific `version`, or use the short form `agent="agent_id"` for the most recent version.

        - `BetaManagedAgentsMultiagentSelfParams object`

          Sentinel roster entry meaning "the agent that owns this configuration". Resolved server-side to a concrete agent reference.

    - `BetaManagedAgentsMultiagentWorkflowsDisabledParams object`

      The agent cannot start workflow runs.

      - `type: "disabled"`
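
The update rules for this type can be modeled as a recursive merge. The sketch below is a local approximation for predicting the result of an update, not the server's implementation. The `merge` and `DEFAULTS` names and the IDs are hypothetical, "no predefined agents" is represented as an empty list, and validation of the merged result is left out.

```python
import copy

# Hypothetical table built from the documented defaults.
ENABLED_MEMBER = {
    "type": "enabled",
    "inline_agents": {"type": "enabled"},
    "predefined_agents": [],  # Assumption: [] stands in for the null default.
}
DEFAULTS = {
    "advisor": {"type": "disabled"},
    "subagents": ENABLED_MEMBER,
    "workflows": ENABLED_MEMBER,
    "inline_agents": {"type": "enabled"},
    "predefined_agents": [],
}


def merge(stored, update):
    """Hypothetical model of the level-by-level merge."""
    result = copy.deepcopy(stored)  # Omitted keys keep their stored values.
    for key, value in update.items():
        if value is None:
            result[key] = copy.deepcopy(DEFAULTS[key])  # null takes the default.
        elif isinstance(value, dict):
            base = stored.get(key, {})
            if base.get("type") != value["type"]:
                # A type change discards the stored object; omitted keys take
                # defaults, which exist only for the default variant's type.
                default = DEFAULTS[key]
                base = default if default["type"] == value["type"] else {}
            result[key] = merge(base, value)
        else:
            result[key] = copy.deepcopy(value)  # Strings and lists replace.
    return result


stored = {
    "type": "multiagent_20261001",
    "advisor": {"type": "enabled", "model": "ADVISOR_MODEL_ID"},
    "subagents": {
        "type": "enabled",
        "inline_agents": {"type": "enabled"},
        "predefined_agents": [{"type": "agent", "id": "AGENT_ID_A", "version": 1}],
    },
    "workflows": {"type": "disabled"},
}
update = {
    "type": "multiagent_20261001",
    "subagents": {"type": "enabled", "inline_agents": {"type": "disabled"}},
    "workflows": None,
}
merged = merge(stored, update)
```

Under these rules, `advisor` is unchanged, `subagents` keeps its stored list while inline agents become disabled, and `workflows` becomes enabled. To turn a member off, send `{"type": "disabled"}`; for `subagents` and `workflows`, `null` has the opposite effect.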

### Beta Managed Agents Read Tool Config

- `BetaManagedAgentsReadToolConfig object`

  Configuration for the read tool.

  - `type: "read"`

  - `enabled: boolean`

  - `name: "read"`

  - `permission_policy: BetaManagedAgentsAlwaysAllowPolicy or BetaManagedAgentsAlwaysAskPolicy or BetaManagedAgentsAutoPolicy`

    Permission policy for tool execution.

    - `BetaManagedAgentsAlwaysAllowPolicy object`

      Tool calls are automatically approved without user confirmation.

      - `type: "always_allow"`

    - `BetaManagedAgentsAlwaysAskPolicy object`

      Tool calls require user confirmation before execution.

      - `type: "always_ask"`

    - `BetaManagedAgentsAutoPolicy object`

      The server decides each tool call individually. From the tool, its input, and the session content so far, it judges whether the call is safe to execute or high-risk: safe calls evaluate to allow, and high-risk calls evaluate to deny. A call the server cannot judge evaluates to ask, or to deny for some causes, such as when the organization is out of credits or has reached a spend limit.

      - `type: "auto"`
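
One consequence of these policies is that `auto` can still require user confirmation. The sketch below tabulates the outcomes each policy can produce, as described above, and checks whether a client should be ready to prompt. The table and the helper name are hypothetical; the outcome strings are the API's `evaluated_permission` values.

```python
# Hypothetical table summarizing the policy descriptions.
POSSIBLE_OUTCOMES = {
    "always_allow": {"allow"},
    "always_ask": {"ask"},
    "auto": {"allow", "deny", "ask"},
}


def may_need_confirmation(tool_config):
    """Hypothetical helper: can this tool's calls require user confirmation?"""
    if not tool_config["enabled"]:
        return False  # A disabled tool is not available to Claude.
    policy = tool_config["permission_policy"]["type"]
    return "ask" in POSSIBLE_OUTCOMES[policy]


read_tool = {
    "type": "read",
    "name": "read",
    "enabled": True,
    "permission_policy": {"type": "auto"},
}
needs_prompt_handler = may_need_confirmation(read_tool)
```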

### Beta Managed Agents Read Tool Config Params

- `BetaManagedAgentsReadToolConfigParams object`

  Configuration override for the read tool.

  - `type: optional "read"`

  - `name: "read"`

    Must be `"read"`.

  - `enabled: optional boolean or null`

    Whether this tool is enabled and available to Claude. Overrides the `default_config` setting.

  - `permission_policy: optional BetaManagedAgentsAlwaysAllowPolicy or BetaManagedAgentsAlwaysAskPolicy or BetaManagedAgentsAutoPolicy or null`

    Permission policy for this tool. Controls whether tool calls are auto-approved or require confirmation.

    - `BetaManagedAgentsAlwaysAllowPolicy object`

      Tool calls are automatically approved without user confirmation.

      - `type: "always_allow"`

    - `BetaManagedAgentsAlwaysAskPolicy object`

      Tool calls require user confirmation before execution.

      - `type: "always_ask"`

    - `BetaManagedAgentsAutoPolicy object`

      The server decides each tool call individually. From the tool, its input, and the session content so far, it judges whether the call is safe to execute or high-risk: safe calls evaluate to allow, and high-risk calls evaluate to deny. A call the server cannot judge evaluates to ask, or to deny for some causes, such as when the organization is out of credits or has reached a spend limit.

      - `type: "auto"`
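
A minimal sketch of a read tool override and of how its `enabled` field takes precedence over `default_config`. The helper `effective_enabled` is hypothetical.

```python
import json

# Override that enables the read tool but requires confirmation for each call.
read_override = {
    "type": "read",  # optional
    "name": "read",  # required
    "enabled": True,
    "permission_policy": {"type": "always_ask"},
}


def effective_enabled(override: dict, default_config: dict) -> bool:
    """Hypothetical helper: the override wins whenever it sets a value."""
    # An omitted `enabled` falls back to default_config.
    return override.get("enabled", default_config["enabled"])


print(json.dumps(read_override, indent=2))
print(effective_enabled(read_override, {"enabled": False}))
```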

### Beta Managed Agents Service Account Execution Identity

- `BetaManagedAgentsServiceAccountExecutionIdentity object`

  The Anthropic-managed service account as returned in API responses.

  - `type: "service_account"`

### Beta Managed Agents Service Account Execution Identity Params

- `BetaManagedAgentsServiceAccountExecutionIdentityParams object`

  The Anthropic-managed service account, which is the default execution principal. Carries no identifier.

  - `type: "service_account"`

### Beta Managed Agents Session Thread Agent

- `BetaManagedAgentsSessionThreadAgent object`

  Resolved `agent` definition for a single `session_thread`. Snapshot of the agent at thread creation time. The multiagent roster is not repeated here; read it from `Session.agent`.

  - `type: "agent"`

  - `id: string`

  - `description: string or null`

  - `execution_identity: BetaManagedAgentsExecutionIdentity`

    Execution principal snapshotted from the agent at session creation. Always present; `{"type": "service_account"}` when runs carry no customer-named principal.

    - `BetaManagedAgentsAWSRoleExecutionIdentity object`

      An AWS IAM role principal as returned in API responses.

      - `type: "aws_role"`

      - `role_arn: string`

        The IAM role's ARN.

    - `BetaManagedAgentsServiceAccountExecutionIdentity object`

      The Anthropic-managed service account as returned in API responses.

      - `type: "service_account"`

  - `mcp_servers: array of BetaManagedAgentsMCPServerURLDefinition`

    - `type: "url"`

    - `name: string`

    - `url: string`

  - `model: BetaManagedAgentsModelConfig`

    Model identifier and configuration.

    - `id: BetaManagedAgentsModel`

      The model that will power your agent.

      See [models](https://docs.anthropic.com/en/docs/models-overview) for additional details and options.

      - `"claude-opus-5-6"`

        Powerful intelligence for coding, knowledge work, and long-running agents

      - `"claude-sonnet-5-6"`

        Efficient model for coding and agents

      - `"claude-fable-5-2"`

        Built for the most ambitious work in coding, enterprise workflows, and the sciences

      - `"claude-haiku-5-5"`

        Fastest model for high-volume, real-time tasks

      - `"claude-sonnet-5-5"`

        Efficient model for coding and agents

      - `"claude-opus-5-5"`

        Powerful intelligence for coding, knowledge work, and long-running agents

      - `"claude-fable-5-1"`

        Frontier intelligence for ambitious tasks across coding, scientific discovery, and enterprise workflows

      - `"claude-sonnet-5"`

        Efficient model for coding and agents

      - `"claude-fable-5"`

        Next generation of intelligence for the hardest knowledge work and coding problems

      - `"claude-opus-5"`

        Powerful intelligence for long-running agents and coding

      - `"claude-opus-4-8"`

        Powerful intelligence for long-running agents and coding

      - `"claude-opus-4-7"`

        Powerful intelligence for long-running agents and coding

      - `"claude-opus-4-6"`

        Powerful intelligence for long-running agents and coding

      - `"claude-sonnet-4-6"`

        Best combination of speed and intelligence

      - `"claude-haiku-4-5"`

      - `"claude-haiku-4-5-20251001"`

      - `"claude-opus-4-5"`

        **Deprecated**: Will reach end-of-life on January 22, 2027. Please migrate to claude-opus-5-5. Visit https://docs.anthropic.com/en/docs/resources/model-deprecations for more information.

        Powerful intelligence for long-running agents and coding

      - `"claude-opus-4-5-20251101"`

        **Deprecated**: Will reach end-of-life on January 22, 2027. Please migrate to claude-opus-5-5. Visit https://docs.anthropic.com/en/docs/resources/model-deprecations for more information.

        Powerful intelligence for long-running agents and coding

      - `string`

    - `effort: optional BetaManagedAgentsEffortLow or BetaManagedAgentsEffortMedium or BetaManagedAgentsEffortHigh or 2 more`

      How hard Claude works on each inference call. One of `low`, `medium`, `high`, `xhigh`, `max`. Always present; resolved to the per-model default at save time when not supplied.

      - `BetaManagedAgentsEffortLow object`

        Low effort. Favors latency over reasoning depth.

        - `type: "low"`

      - `BetaManagedAgentsEffortMedium object`

        Medium effort. Balances latency and reasoning depth.

        - `type: "medium"`

      - `BetaManagedAgentsEffortHigh object`

        High effort. Favors reasoning depth.

        - `type: "high"`

      - `BetaManagedAgentsEffortXHigh object`

        Extra-high effort. Not all models accept this level.

        - `type: "xhigh"`

      - `BetaManagedAgentsEffortMax object`

        Maximum effort. Favors reasoning depth over latency.

        - `type: "max"`

    - `inference_geo: optional string`

      Geographic region for model inference. When unset, requests fall back to the workspace's `default_inference_geo`.

    - `speed: optional "standard" or "fast"`

      Inference speed mode. `fast` provides significantly faster output token generation at premium pricing. Defaults to `standard`. Not all models support `fast`; invalid combinations are rejected at create time.

      - `"standard"`

      - `"fast"`

  - `name: string`

  - `skills: array of BetaManagedAgentsAnthropicSkill or BetaManagedAgentsCustomSkill`

    - `BetaManagedAgentsAnthropicSkill object`

      A resolved Anthropic-managed skill.

      - `type: "anthropic"`

      - `skill_id: string`

      - `version: string`

    - `BetaManagedAgentsCustomSkill object`

      A resolved user-created custom skill.

      - `type: "custom"`

      - `skill_id: string`

      - `version: string`

  - `system: string or null`

  - `tools: array of BetaManagedAgentsAgentToolset20260401 or BetaManagedAgentsMCPToolset or BetaManagedAgentsCustomTool`

    - `BetaManagedAgentsAgentToolset20260401 object`

      - `type: "agent_toolset_20260401"`

      - `configs: array of BetaManagedAgentsAgentToolConfig`

        - `BetaManagedAgentsBashToolConfig object`

          Configuration for the bash tool.

          - `type: "bash"`

          - `enabled: boolean`

          - `name: "bash"`

          - `permission_policy: BetaManagedAgentsAlwaysAllowPolicy or BetaManagedAgentsAlwaysAskPolicy or BetaManagedAgentsAutoPolicy`

            Permission policy for tool execution.

            - `BetaManagedAgentsAlwaysAllowPolicy object`

              Tool calls are automatically approved without user confirmation.

              - `type: "always_allow"`

            - `BetaManagedAgentsAlwaysAskPolicy object`

              Tool calls require user confirmation before execution.

              - `type: "always_ask"`

            - `BetaManagedAgentsAutoPolicy object`

              The server decides each tool call individually. From the tool, its input, and the session content so far, it judges whether the call is safe to execute or high-risk: a safe call evaluates to allow, and a high-risk call evaluates to deny. A call the server cannot judge evaluates to ask or, for some causes, to deny (for example, when the organization is out of credits or has reached a spend limit).

              - `type: "auto"`

        - `BetaManagedAgentsEditToolConfig object`

          Configuration for the edit tool.

          - `type: "edit"`

          - `enabled: boolean`

          - `name: "edit"`

          - `permission_policy: BetaManagedAgentsAlwaysAllowPolicy or BetaManagedAgentsAlwaysAskPolicy or BetaManagedAgentsAutoPolicy`

            Permission policy for tool execution.

            - `BetaManagedAgentsAlwaysAllowPolicy object`

              Tool calls are automatically approved without user confirmation.

            - `BetaManagedAgentsAlwaysAskPolicy object`

              Tool calls require user confirmation before execution.

            - `BetaManagedAgentsAutoPolicy object`

              The server decides each tool call individually. From the tool, its input, and the session content so far, it judges whether the call is safe to execute or high-risk: a safe call evaluates to allow, and a high-risk call evaluates to deny. A call the server cannot judge evaluates to ask or, for some causes, to deny (for example, when the organization is out of credits or has reached a spend limit).

        - `BetaManagedAgentsReadToolConfig object`

          Configuration for the read tool.

          - `type: "read"`

          - `enabled: boolean`

          - `name: "read"`

          - `permission_policy: BetaManagedAgentsAlwaysAllowPolicy or BetaManagedAgentsAlwaysAskPolicy or BetaManagedAgentsAutoPolicy`

            Permission policy for tool execution.

            - `BetaManagedAgentsAlwaysAllowPolicy object`

              Tool calls are automatically approved without user confirmation.

            - `BetaManagedAgentsAlwaysAskPolicy object`

              Tool calls require user confirmation before execution.

            - `BetaManagedAgentsAutoPolicy object`

              The server decides each tool call individually. From the tool, its input, and the session content so far, it judges whether the call is safe to execute or high-risk: a safe call evaluates to allow, and a high-risk call evaluates to deny. A call the server cannot judge evaluates to ask or, for some causes, to deny (for example, when the organization is out of credits or has reached a spend limit).

        - `BetaManagedAgentsWriteToolConfig object`

          Configuration for the write tool.

          - `type: "write"`

          - `enabled: boolean`

          - `name: "write"`

          - `permission_policy: BetaManagedAgentsAlwaysAllowPolicy or BetaManagedAgentsAlwaysAskPolicy or BetaManagedAgentsAutoPolicy`

            Permission policy for tool execution.

            - `BetaManagedAgentsAlwaysAllowPolicy object`

              Tool calls are automatically approved without user confirmation.

            - `BetaManagedAgentsAlwaysAskPolicy object`

              Tool calls require user confirmation before execution.

            - `BetaManagedAgentsAutoPolicy object`

              The server decides each tool call individually. From the tool, its input, and the session content so far, it judges whether the call is safe to execute or high-risk: a safe call evaluates to allow, and a high-risk call evaluates to deny. A call the server cannot judge evaluates to ask or, for some causes, to deny (for example, when the organization is out of credits or has reached a spend limit).

        - `BetaManagedAgentsGlobToolConfig object`

          Configuration for the glob tool.

          - `type: "glob"`

          - `enabled: boolean`

          - `name: "glob"`

          - `permission_policy: BetaManagedAgentsAlwaysAllowPolicy or BetaManagedAgentsAlwaysAskPolicy or BetaManagedAgentsAutoPolicy`

            Permission policy for tool execution.

            - `BetaManagedAgentsAlwaysAllowPolicy object`

              Tool calls are automatically approved without user confirmation.

            - `BetaManagedAgentsAlwaysAskPolicy object`

              Tool calls require user confirmation before execution.

            - `BetaManagedAgentsAutoPolicy object`

              The server decides each tool call individually. From the tool, its input, and the session content so far, it judges whether the call is safe to execute or high-risk: a safe call evaluates to allow, and a high-risk call evaluates to deny. A call the server cannot judge evaluates to ask or, for some causes, to deny (for example, when the organization is out of credits or has reached a spend limit).

        - `BetaManagedAgentsGrepToolConfig object`

          Configuration for the grep tool.

          - `type: "grep"`

          - `enabled: boolean`

          - `name: "grep"`

          - `permission_policy: BetaManagedAgentsAlwaysAllowPolicy or BetaManagedAgentsAlwaysAskPolicy or BetaManagedAgentsAutoPolicy`

            Permission policy for tool execution.

            - `BetaManagedAgentsAlwaysAllowPolicy object`

              Tool calls are automatically approved without user confirmation.

            - `BetaManagedAgentsAlwaysAskPolicy object`

              Tool calls require user confirmation before execution.

            - `BetaManagedAgentsAutoPolicy object`

              The server decides each tool call individually. From the tool, its input, and the session content so far, it judges whether the call is safe to execute or high-risk: a safe call evaluates to allow, and a high-risk call evaluates to deny. A call the server cannot judge evaluates to ask or, for some causes, to deny (for example, when the organization is out of credits or has reached a spend limit).

        - `BetaManagedAgentsWebFetchToolConfig object`

          Configuration for the web_fetch tool.

          - `type: "web_fetch"`

          - `enabled: boolean`

          - `name: "web_fetch"`

          - `permission_policy: BetaManagedAgentsAlwaysAllowPolicy or BetaManagedAgentsAlwaysAskPolicy or BetaManagedAgentsAutoPolicy`

            Permission policy for tool execution.

            - `BetaManagedAgentsAlwaysAllowPolicy object`

              Tool calls are automatically approved without user confirmation.

            - `BetaManagedAgentsAlwaysAskPolicy object`

              Tool calls require user confirmation before execution.

            - `BetaManagedAgentsAutoPolicy object`

              The server decides each tool call individually. From the tool, its input, and the session content so far, it judges whether the call is safe to execute or high-risk: a safe call evaluates to allow, and a high-risk call evaluates to deny. A call the server cannot judge evaluates to ask or, for some causes, to deny (for example, when the organization is out of credits or has reached a spend limit).

          - `url_sources: BetaManagedAgentsWebFetchURLSources or null`

            Which sources contribute URLs the tool may fetch, always in the object form. Null when not set, which allows every source.

            - `client_tool_results: BetaManagedAgentsWebFetchURLSourceToolFilter or null`

              Which custom tools' results contribute URLs that may be fetched. Null when not set, which allows every custom tool's results.

              - `BetaManagedAgentsWebFetchURLSourceAll object`

                Every URL from this source may be fetched. This is the default.

                - `type: "all"`

              - `BetaManagedAgentsWebFetchURLSourceNone object`

                This source contributes no URLs that may be fetched.

                - `type: "none"`

              - `BetaManagedAgentsWebFetchURLSourceOnly object`

                Only the named tools' results contribute URLs that may be fetched.

                - `type: "only"`

                - `tools: array of BetaManagedAgentsWebFetchURLSourceToolReference`

                  The tools whose results contribute. Between 1 and 128 entries, each with a unique name. An empty list is rejected; use "none" to exclude every tool's results.

                  - `type: "tool_reference"`

                    Must be "tool_reference".

                  - `name: string`

                    Name of the tool. Compared exactly, so the match is case-sensitive.

                    minLength: 1, maxLength: 128

              - `BetaManagedAgentsWebFetchURLSourceExcept object`

                Every tool's results contribute URLs that may be fetched, except the named tools' results.

                - `type: "except"`

                - `tools: array of BetaManagedAgentsWebFetchURLSourceToolReference`

                  The tools whose results do not contribute. Between 1 and 128 entries, each with a unique name. An empty list is rejected; use "all" to include every tool's results.

                  - `type: "tool_reference"`

                    Must be "tool_reference".

                  - `name: string`

                    Name of the tool. Compared exactly, so the match is case-sensitive.

                    minLength: 1, maxLength: 128

            - `server_tool_results: BetaManagedAgentsWebFetchURLSourceToolFilter or null`

              Which of the web_search and web_fetch tools' results contribute URLs that may be fetched. Null when not set, which allows both.

            - `user_input: BetaManagedAgentsWebFetchURLSourceUserInput or null`

              Whether URLs in the text of user messages may be fetched. Null when not set, which allows them.

              - `BetaManagedAgentsWebFetchURLSourceAll object`

                Every URL from this source may be fetched. This is the default.

              - `BetaManagedAgentsWebFetchURLSourceNone object`

                This source contributes no URLs that may be fetched.

          - `allowed_domains: optional array of string`

          - `blocked_domains: optional array of string`

          - `max_content_tokens: optional number or null`

            format: int32

        - `BetaManagedAgentsWebSearchToolConfig object`

          Configuration for the web_search tool.

          - `type: "web_search"`

          - `enabled: boolean`

          - `name: "web_search"`

          - `permission_policy: BetaManagedAgentsAlwaysAllowPolicy or BetaManagedAgentsAlwaysAskPolicy or BetaManagedAgentsAutoPolicy`

            Permission policy for tool execution.

            - `BetaManagedAgentsAlwaysAllowPolicy object`

              Tool calls are automatically approved without user confirmation.

            - `BetaManagedAgentsAlwaysAskPolicy object`

              Tool calls require user confirmation before execution.

            - `BetaManagedAgentsAutoPolicy object`

              The server decides each tool call individually. From the tool, its input, and the session content so far, it judges whether the call is safe to execute or high-risk: a safe call evaluates to allow, and a high-risk call evaluates to deny. A call the server cannot judge evaluates to ask or, for some causes, to deny (for example, when the organization is out of credits or has reached a spend limit).

          - `allowed_domains: optional array of string`

          - `blocked_domains: optional array of string`

          - `user_location: optional BetaManagedAgentsUserLocation or null`

            Approximate user location for search result localization.

            - `type: "approximate"`

              Location precision. Only "approximate" is supported.

            - `city: optional string or null`

              City name.

              minLength: 1, maxLength: 255

            - `country: optional string or null`

              Two-letter ISO 3166-1 country code, uppercase.

              pattern: ^[A-Z]{2}$

            - `region: optional string or null`

              Region or state name.

              minLength: 1, maxLength: 255

            - `timezone: optional string or null`

              IANA timezone identifier, e.g. "America/Los_Angeles".

              minLength: 1, maxLength: 255

      - `default_config: BetaManagedAgentsAgentToolsetDefaultConfig`

        Resolved default configuration for agent tools.

        - `enabled: boolean`

        - `permission_policy: BetaManagedAgentsAlwaysAllowPolicy or BetaManagedAgentsAlwaysAskPolicy or BetaManagedAgentsAutoPolicy`

          Permission policy for tool execution.

          - `BetaManagedAgentsAlwaysAllowPolicy object`

            Tool calls are automatically approved without user confirmation.

          - `BetaManagedAgentsAlwaysAskPolicy object`

            Tool calls require user confirmation before execution.

          - `BetaManagedAgentsAutoPolicy object`

            The server decides each tool call individually. From the tool, its input, and the session content so far, it judges whether the call is safe to execute or high-risk: a safe call evaluates to allow, and a high-risk call evaluates to deny. A call the server cannot judge evaluates to ask or, for some causes, to deny (for example, when the organization is out of credits or has reached a spend limit).

    - `BetaManagedAgentsMCPToolset object`

      - `type: "mcp_toolset"`

      - `configs: array of BetaManagedAgentsMCPToolConfig`

        - `enabled: boolean`

        - `name: string`

        - `permission_policy: BetaManagedAgentsAlwaysAllowPolicy or BetaManagedAgentsAlwaysAskPolicy or BetaManagedAgentsAutoPolicy`

          Permission policy for tool execution.

          - `BetaManagedAgentsAlwaysAllowPolicy object`

            Tool calls are automatically approved without user confirmation.

          - `BetaManagedAgentsAlwaysAskPolicy object`

            Tool calls require user confirmation before execution.

          - `BetaManagedAgentsAutoPolicy object`

            The server decides each tool call individually. From the tool, its input, and the session content so far, it judges whether the call is safe to execute or high-risk: a safe call evaluates to allow, and a high-risk call evaluates to deny. A call the server cannot judge evaluates to ask or, for some causes, to deny (for example, when the organization is out of credits or has reached a spend limit).

      - `default_config: BetaManagedAgentsMCPToolsetDefaultConfig`

        Resolved default configuration for all tools from an MCP server.

        - `enabled: boolean`

        - `permission_policy: BetaManagedAgentsAlwaysAllowPolicy or BetaManagedAgentsAlwaysAskPolicy or BetaManagedAgentsAutoPolicy`

          Permission policy for tool execution.

          - `BetaManagedAgentsAlwaysAllowPolicy object`

            Tool calls are automatically approved without user confirmation.

          - `BetaManagedAgentsAlwaysAskPolicy object`

            Tool calls require user confirmation before execution.

          - `BetaManagedAgentsAutoPolicy object`

            The server decides each tool call individually. From the tool, its input, and the session content so far, it judges whether the call is safe to execute or high-risk: a safe call evaluates to allow, and a high-risk call evaluates to deny. A call the server cannot judge evaluates to ask or, for some causes, to deny (for example, when the organization is out of credits or has reached a spend limit).

      - `mcp_server_name: string`

    - `BetaManagedAgentsCustomTool object`

      A custom tool as returned in API responses.

      - `type: "custom"`

      - `description: string`

      - `input_schema: BetaManagedAgentsCustomToolInputSchema`

        JSON Schema for custom tool input parameters.

        - `type: "object"`

        - `properties: optional map[unknown] or null`

        - `required: optional array of string or null`

      - `name: string`

      - `permission_policy: optional BetaManagedAgentsAlwaysAllowPolicy or BetaManagedAgentsAlwaysAskPolicy or BetaManagedAgentsAutoPolicy`

        Permission policy for this tool. Can be absent when none was set; an absent policy means `always_allow`.

        - `BetaManagedAgentsAlwaysAllowPolicy object`

          Tool calls are automatically approved without user confirmation.

        - `BetaManagedAgentsAlwaysAskPolicy object`

          Tool calls require user confirmation before execution.

        - `BetaManagedAgentsAutoPolicy object`

          The server decides each tool call individually. From the tool, its input, and the session content so far, it judges whether the call is safe to execute or high-risk: a safe call evaluates to allow, and a high-risk call evaluates to deny. A call the server cannot judge evaluates to ask or, for some causes, to deny (for example, when the organization is out of credits or has reached a spend limit).

  - `version: number`

    format: int32
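
The `execution_identity` and `tools` fields are unions discriminated by `type`. This minimal sketch walks both to report the execution principal and each listed tool's policy. The helper `summarize_thread_agent`, the `server/tool` key format, and the names in the trimmed sample object (`tickets`, `create`, `lookup`) are hypothetical.

```python
def summarize_thread_agent(agent: dict) -> dict:
    """Hypothetical helper: report the principal and per-tool policy types."""
    identity = agent["execution_identity"]
    if identity["type"] == "aws_role":
        principal = identity["role_arn"]
    else:
        principal = "service_account"  # this variant has no identifier

    policies = {}
    for tool in agent["tools"]:
        if tool["type"] == "custom":
            # An absent policy on a custom tool means always_allow.
            policy = tool.get("permission_policy") or {"type": "always_allow"}
            policies[tool["name"]] = policy["type"]
            continue
        # Both toolset variants list per-tool entries under "configs".
        prefix = ""
        if tool["type"] == "mcp_toolset":
            prefix = tool["mcp_server_name"] + "/"  # hypothetical key format
        for config in tool["configs"]:
            if config["enabled"]:
                policies[prefix + config["name"]] = config["permission_policy"]["type"]
    return {"principal": principal, "policies": policies}


# Hypothetical sample, trimmed to the fields the helper reads.
sample = {
    "execution_identity": {"type": "service_account"},
    "tools": [
        {
            "type": "agent_toolset_20260401",
            "configs": [
                {"name": "bash", "enabled": True, "permission_policy": {"type": "auto"}},
                {"name": "write", "enabled": False, "permission_policy": {"type": "always_ask"}},
            ],
        },
        {
            "type": "mcp_toolset",
            "mcp_server_name": "tickets",
            "configs": [
                {"name": "create", "enabled": True, "permission_policy": {"type": "always_ask"}},
            ],
        },
        {"type": "custom", "name": "lookup"},
    ],
}

print(summarize_thread_agent(sample))
```

The sketch reports only enabled tools that have an entry in `configs` and does not read either toolset's `default_config`.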

### Beta Managed Agents Skill Params

- `BetaManagedAgentsSkillParams = BetaManagedAgentsAnthropicSkillParams or BetaManagedAgentsCustomSkillParams`

  Skill to load in the session container.

  - `BetaManagedAgentsAnthropicSkillParams object`

    An Anthropic-managed skill.

    - `type: "anthropic"`

    - `skill_id: string`

      Identifier of the Anthropic skill (e.g., "xlsx").

      minLength: 1, maxLength: 64

    - `version: optional string or null`

      Version to pin. Defaults to the latest version if omitted.

      minLength: 1, maxLength: 64

  - `BetaManagedAgentsCustomSkillParams object`

    A user-created custom skill.

    - `type: "custom"`

    - `skill_id: string`

      Tagged ID of the custom skill (e.g., "skill_01XJ5...").

      minLength: 1, maxLength: 64

    - `version: optional string or null`

      Version to pin. Defaults to the latest version if omitted.

      minLength: 1, maxLength: 64
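
A minimal sketch that builds one entry of each skill type and checks the length limits above before sending. The helper `skill_entry`, the ID `skill_EXAMPLE`, and the version `"1"` are hypothetical placeholders.

```python
from typing import Optional


def skill_entry(kind: str, skill_id: str, version: Optional[str] = None) -> dict:
    """Hypothetical helper: build an "anthropic" or "custom" skill entry."""
    if kind not in ("anthropic", "custom"):
        raise ValueError(f"unknown skill type: {kind}")
    # skill_id and version are both limited to 1-64 characters.
    for value in (skill_id, version):
        if value is not None and not 1 <= len(value) <= 64:
            raise ValueError("skill_id and version must be 1-64 characters")

    entry = {"type": kind, "skill_id": skill_id}
    if version is not None:
        entry["version"] = version  # omit to use the latest version
    return entry


skills = [
    skill_entry("anthropic", "xlsx"),
    skill_entry("custom", "skill_EXAMPLE", version="1"),  # hypothetical ID and version
]
print(skills)
```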

### Beta Managed Agents URL MCP Server Params

- `BetaManagedAgentsURLMCPServerParams object`

  URL-based MCP server connection.

  - `type: "url"`

  - `name: string`

    Unique name for this server, referenced by `mcp_toolset` configurations. 1-255 characters.

    minLength: 1, maxLength: 255

  - `url: string`

    Endpoint URL for the MCP server.

    maxLength: 2048
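
The server's `name` is the key that an `mcp_toolset` entry points at. This minimal sketch pairs the two and flags references with no matching server. The name `tickets`, the URL, and the helper `unresolved_servers` are hypothetical, and it assumes the request-side toolset entry uses the same `mcp_server_name` field as the resolved `BetaManagedAgentsMCPToolset`.

```python
# Hypothetical server name and URL.
mcp_servers = [
    {"type": "url", "name": "tickets", "url": "https://mcp.example.com/mcp"},
]

# Assumption: the toolset refers to the server through mcp_server_name.
tools = [
    {"type": "mcp_toolset", "mcp_server_name": "tickets"},
]


def unresolved_servers(servers: list, tool_entries: list) -> set:
    """Hypothetical helper: toolset references that match no declared server."""
    declared = {server["name"] for server in servers}
    referenced = {
        entry["mcp_server_name"]
        for entry in tool_entries
        if entry["type"] == "mcp_toolset"
    }
    return referenced - declared


print(unresolved_servers(mcp_servers, tools))
```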

### Beta Managed Agents User Location

- `BetaManagedAgentsUserLocation object`

  Approximate user location for search result localization.

  - `type: "approximate"`

    Location precision. Only "approximate" is supported.

  - `city: optional string or null`

    City name.

    minLength: 1, maxLength: 255

  - `country: optional string or null`

    Two-letter ISO 3166-1 country code, uppercase.

    pattern: ^[A-Z]{2}$

  - `region: optional string or null`

    Region or state name.

    minLength: 1, maxLength: 255

  - `timezone: optional string or null`

    IANA timezone identifier, e.g. "America/Los_Angeles".

    minLength: 1, maxLength: 255
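
A minimal sketch of a location object and a client-side check of the constraints above. The helper `location_errors` and the sample city, region, and country are hypothetical. It checks only format, not whether a country code or timezone actually exists.

```python
import re

# Hypothetical sample values.
user_location = {
    "type": "approximate",
    "city": "San Francisco",
    "region": "California",
    "country": "US",
    "timezone": "America/Los_Angeles",
}


def location_errors(location: dict) -> list:
    """Hypothetical helper: names of fields that break the listed constraints."""
    errors = []
    if location.get("type") != "approximate":
        errors.append("type")
    country = location.get("country")
    # Exactly two uppercase ASCII letters; null or omitted is allowed.
    if country is not None and not re.fullmatch(r"[A-Z]{2}", country):
        errors.append("country")
    for field in ("city", "region", "timezone"):
        value = location.get(field)
        if value is not None and not 1 <= len(value) <= 255:
            errors.append(field)
    return errors


print(location_errors(user_location))
```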

### Beta Managed Agents Web Fetch Tool Config

- `BetaManagedAgentsWebFetchToolConfig object`

  Configuration for the web_fetch tool.

  - `type: "web_fetch"`

  - `enabled: boolean`

  - `name: "web_fetch"`

  - `permission_policy: BetaManagedAgentsAlwaysAllowPolicy or BetaManagedAgentsAlwaysAskPolicy or BetaManagedAgentsAutoPolicy`

    Permission policy for tool execution.

    - `BetaManagedAgentsAlwaysAllowPolicy object`

      Tool calls are automatically approved without user confirmation.

      - `type: "always_allow"`

    - `BetaManagedAgentsAlwaysAskPolicy object`

      Tool calls require user confirmation before execution.

      - `type: "always_ask"`

    - `BetaManagedAgentsAutoPolicy object`

      The server decides each tool call individually. From the tool, its input, and the session content so far, it judges whether the call is safe to execute or high-risk: a safe call evaluates to allow, and a high-risk call evaluates to deny. A call the server cannot judge evaluates to ask or, for some causes, to deny (for example, when the organization is out of credits or has reached a spend limit).

      - `type: "auto"`

  - `url_sources: BetaManagedAgentsWebFetchURLSources or null`

    Which sources contribute URLs the tool may fetch, always in the object form. Null when not set, which allows every source.

    - `client_tool_results: BetaManagedAgentsWebFetchURLSourceToolFilter or null`

      Which custom tools' results contribute URLs that may be fetched. Null when not set, which allows every custom tool's results.

      - `BetaManagedAgentsWebFetchURLSourceAll object`

        Every URL from this source may be fetched. This is the default.

        - `type: "all"`

      - `BetaManagedAgentsWebFetchURLSourceNone object`

        This source contributes no URLs that may be fetched.

        - `type: "none"`

      - `BetaManagedAgentsWebFetchURLSourceOnly object`

        Only the named tools' results contribute URLs that may be fetched.

        - `type: "only"`

        - `tools: array of BetaManagedAgentsWebFetchURLSourceToolReference`

          The tools whose results contribute. Between 1 and 128 entries, each with a unique name. An empty list is rejected; use "none" to exclude every tool's results.

          - `type: "tool_reference"`

            Must be "tool_reference".

          - `name: string`

            Name of the tool. Compared exactly, so the match is case-sensitive.

            minLength: 1, maxLength: 128

      - `BetaManagedAgentsWebFetchURLSourceExcept object`

        Every tool's results contribute URLs that may be fetched, except the named tools' results.

        - `type: "except"`

        - `tools: array of BetaManagedAgentsWebFetchURLSourceToolReference`

          The tools whose results do not contribute. Between 1 and 128 entries, each with a unique name. An empty list is rejected; use "all" to include every tool's results.

          - `type: "tool_reference"`

            Must be "tool_reference".

          - `name: string`

            Name of the tool. Compared exactly, so the match is case-sensitive.

            minLength: 1, maxLength: 128

    - `server_tool_results: BetaManagedAgentsWebFetchURLSourceToolFilter or null`

      Which of the web_search and web_fetch tools' results contribute URLs that may be fetched. Null when not set, which allows both.

    - `user_input: BetaManagedAgentsWebFetchURLSourceUserInput or null`

      Whether URLs in the text of user messages may be fetched. Null when not set, which allows them.

      - `BetaManagedAgentsWebFetchURLSourceAll object`

        Every URL from this source may be fetched. This is the default.

      - `BetaManagedAgentsWebFetchURLSourceNone object`

        This source contributes no URLs that may be fetched.

  - `allowed_domains: optional array of string`

  - `blocked_domains: optional array of string`

  - `max_content_tokens: optional number or null`

    format: int32
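
The four filter types under `url_sources` each answer one question: do a given tool's results contribute fetchable URLs? This minimal sketch models that rule and is not the server's implementation. The helper `tool_contributes` and the tool name `search_docs` are hypothetical.

```python
from typing import Optional


def tool_contributes(tool_filter: Optional[dict], tool_name: str) -> bool:
    """Hypothetical helper: whether tool_name's results supply fetchable URLs."""
    if tool_filter is None:
        return True  # not set, so every tool's results are allowed
    kind = tool_filter["type"]
    if kind == "all":
        return True
    if kind == "none":
        return False

    # Names are compared exactly, so the lookup is case-sensitive.
    listed = tool_name in {ref["name"] for ref in tool_filter["tools"]}
    if kind == "only":
        return listed
    if kind == "except":
        return not listed
    raise ValueError(f"unknown filter type: {kind}")


# Hypothetical custom tool name.
only_docs = {
    "type": "only",
    "tools": [{"type": "tool_reference", "name": "search_docs"}],
}
print(tool_contributes(only_docs, "search_docs"))
```

The same filter shape applies to `client_tool_results` and `server_tool_results`, while `user_input` accepts only `all` or `none`.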

### Beta Managed Agents Web Fetch Tool Config Params
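
A minimal sketch of an override built from the parameters in this section, with a model of the domain rule (the host equals a listed domain or is a subdomain of one) and of the string shorthand for `url_sources` values. The helpers `host_matches` and `expand_shorthand` and the token limit are hypothetical, and the server's exact host normalization may differ.

```python
from typing import Union
from urllib.parse import urlsplit

web_fetch_override = {
    "name": "web_fetch",
    "allowed_domains": ["docs.example.com"],  # excludes blocked_domains
    "max_content_tokens": 5000,  # hypothetical limit
    "url_sources": {"client_tool_results": "none"},  # string shorthand
}


def host_matches(url: str, domains: list) -> bool:
    """Hypothetical helper: the URL's host is a listed domain or a subdomain."""
    # Assumption: domains are lowercase, since hostname is lowercased.
    host = urlsplit(url).hostname or ""
    # The leading dot keeps "notdocs.example.com" from matching.
    return any(host == d or host.endswith("." + d) for d in domains)


def expand_shorthand(value: Union[str, dict]) -> dict:
    """Hypothetical helper: turn "all" or "none" into the object form."""
    return {"type": value} if isinstance(value, str) else value


allowed = web_fetch_override["allowed_domains"]
print(host_matches("https://v2.docs.example.com/page", allowed))
print(expand_shorthand(web_fetch_override["url_sources"]["client_tool_results"]))
```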

- `BetaManagedAgentsWebFetchToolConfigParams object`

  Configuration override for the web_fetch tool.

  - `type: optional "web_fetch"`

  - `name: "web_fetch"`

    Must be "web_fetch".

  - `allowed_domains: optional array of string`

    Only fetch URLs whose host is one of these domains or a subdomain of one. Each entry is a plain hostname like "docs.example.com" (no scheme, port, or path). At most 64 entries; an empty list is rejected (omit the field instead). Cannot be combined with blocked_domains.

  - `blocked_domains: optional array of string`

    Never fetch URLs whose host is one of these domains or a subdomain of one. Each entry is a plain hostname like "ads.example.com" (no scheme, port, or path). At most 64 entries; an empty list is rejected (omit the field instead). Cannot be combined with allowed_domains.

  - `enabled: optional boolean or null`

    Whether this tool is enabled and available to Claude. Overrides the `default_config` setting.

  - `max_content_tokens: optional number or null`

    Maximum number of tokens of fetched text content to include in context per call. Does not apply to binary content such as PDFs.

    format: int32

  - `permission_policy: optional BetaManagedAgentsAlwaysAllowPolicy or BetaManagedAgentsAlwaysAskPolicy or BetaManagedAgentsAutoPolicy or null`

    Permission policy for this tool. Controls whether tool calls are auto-approved or require confirmation.

    - `BetaManagedAgentsAlwaysAllowPolicy object`

      Tool calls are automatically approved without user confirmation.

      - `type: "always_allow"`

    - `BetaManagedAgentsAlwaysAskPolicy object`

      Tool calls require user confirmation before execution.

      - `type: "always_ask"`

    - `BetaManagedAgentsAutoPolicy object`

      The server decides each tool call individually. From the tool, its input, and the session content so far, it judges whether the call is safe to execute or high-risk: a safe call evaluates to allow, and a high-risk call evaluates to deny. A call the server cannot judge evaluates to ask or, for some causes, to deny (for example, when the organization is out of credits or has reached a spend limit).

      - `type: "auto"`

  - `url_sources: optional BetaManagedAgentsWebFetchURLSourcesParams or null`

    Which sources contribute URLs the tool may fetch. Omit to allow every source.

    - `client_tool_results: optional BetaManagedAgentsWebFetchURLSourceToolFilterParams or null`

      Which custom tools' results contribute URLs that may be fetched: "all" (the default), "none", or an `only` or `except` list. Each name in a list must be a custom tool in the same `tools` array.

      - `BetaManagedAgentsWebFetchURLSourceShorthand = "all" or "none"`

        String shorthand for a `url_sources` value whose only field is `type`: `"all"` means `{"type": "all"}` and `"none"` means `{"type": "none"}`.

        - `"all"`

        - `"none"`

      - `BetaManagedAgentsWebFetchURLSourceToolFilter = BetaManagedAgentsWebFetchURLSourceAll or BetaManagedAgentsWebFetchURLSourceNone or BetaManagedAgentsWebFetchURLSourceOnly or BetaManagedAgentsWebFetchURLSourceExcept`

        Which tools' results contribute URLs that may be fetched.

        - `BetaManagedAgentsWebFetchURLSourceAll object`

          Every URL from this source may be fetched. This is the default.

          - `type: "all"`

        - `BetaManagedAgentsWebFetchURLSourceNone object`

          This source contributes no URLs that may be fetched.

          - `type: "none"`

        - `BetaManagedAgentsWebFetchURLSourceOnly object`

          Only the named tools' results contribute URLs that may be fetched.

          - `type: "only"`

          - `tools: array of BetaManagedAgentsWebFetchURLSourceToolReference`

            The tools whose results contribute. Must contain 1 to 128 entries with unique names. An empty list is rejected; use "none" to exclude every tool's results.

            - `type: "tool_reference"`

              Must be "tool_reference".

            - `name: string`

              Name of the tool. Matching is exact and case-sensitive.

              minLength: 1, maxLength: 128

        - `BetaManagedAgentsWebFetchURLSourceExcept object`

          Every tool's results contribute URLs that may be fetched, except the named tools' results.

          - `type: "except"`

          - `tools: array of BetaManagedAgentsWebFetchURLSourceToolReference`

            The tools whose results do not contribute. Must contain 1 to 128 entries with unique names. An empty list is rejected; use "all" to include every tool's results.

            - `type: "tool_reference"`

              Must be "tool_reference".

            - `name: string`

              Name of the tool. Matching is exact and case-sensitive.

              minLength: 1, maxLength: 128

    - `server_tool_results: optional BetaManagedAgentsWebFetchURLSourceToolFilterParams or null`

      Which of the `web_search` and `web_fetch` tools' results contribute URLs that may be fetched: "all" (the default), "none", or an `only` or `except` list. Each name in a list must be "web_search" or "web_fetch".

    - `user_input: optional BetaManagedAgentsWebFetchURLSourceUserInputParams or null`

      Whether URLs in the text of user messages may be fetched: "all" (the default) or "none".

      - `BetaManagedAgentsWebFetchURLSourceShorthand = "all" or "none"`

        String shorthand for a `url_sources` value whose only field is `type`: `"all"` means `{"type": "all"}` and `"none"` means `{"type": "none"}`.

      - `BetaManagedAgentsWebFetchURLSourceUserInput = BetaManagedAgentsWebFetchURLSourceAll or BetaManagedAgentsWebFetchURLSourceNone`

        Whether URLs in the text of user messages may be fetched.

        - `BetaManagedAgentsWebFetchURLSourceAll object`

          Every URL from this source may be fetched. This is the default.

        - `BetaManagedAgentsWebFetchURLSourceNone object`

          This source contributes no URLs that may be fetched.
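
A minimal sketch of a `web_fetch` override and of the "host is one of these domains or a subdomain of one" rule. The `name` value must be `"web_fetch"`, the other field values are illustrative, and `host_matches` and `domain_rules_allow` are hypothetical local helpers rather than the server's implementation.

```python
from urllib.parse import urlsplit

# Illustrative override; "name" must be "web_fetch".
web_fetch_config = {
    "name": "web_fetch",
    "enabled": True,
    "allowed_domains": ["example.com"],  # cannot be combined with blocked_domains
    "max_content_tokens": 20000,
    "permission_policy": {"type": "always_allow"},
    "url_sources": {"user_input": "all", "client_tool_results": "none"},
}


def host_matches(url: str, domains: list) -> bool:
    """Hypothetical helper: True if the URL's host is a listed domain or a subdomain of one."""
    # urlsplit lowercases the hostname; lowercase domain entries are assumed.
    host = urlsplit(url).hostname or ""
    return any(host == d or host.endswith("." + d) for d in domains)


def domain_rules_allow(url: str, config: dict) -> bool:
    """Hypothetical helper: apply whichever domain list is set, if any."""
    if "allowed_domains" in config:
        return host_matches(url, config["allowed_domains"])
    if "blocked_domains" in config:
        return not host_matches(url, config["blocked_domains"])
    return True


print(domain_rules_allow("https://docs.example.com/guide", web_fetch_config))  # True
print(domain_rules_allow("https://notexample.com/", web_fetch_config))  # False
```

The leading dot in the suffix check keeps `notexample.com` from matching `example.com`.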

### Beta Managed Agents Web Fetch URL Source All

- `BetaManagedAgentsWebFetchURLSourceAll object`

  Every URL from this source may be fetched. This is the default.

  - `type: "all"`

### Beta Managed Agents Web Fetch URL Source Except

- `BetaManagedAgentsWebFetchURLSourceExcept object`

  Every tool's results contribute URLs that may be fetched, except the named tools' results.

  - `type: "except"`

  - `tools: array of BetaManagedAgentsWebFetchURLSourceToolReference`

    The tools whose results do not contribute. Must contain 1 to 128 entries with unique names. An empty list is rejected; use "all" to include every tool's results.

    - `type: "tool_reference"`

      Must be "tool_reference".

    - `name: string`

      Name of the tool. Matching is exact and case-sensitive.

      minLength: 1, maxLength: 128

### Beta Managed Agents Web Fetch URL Source None

- `BetaManagedAgentsWebFetchURLSourceNone object`

  This source contributes no URLs that may be fetched.

  - `type: "none"`

### Beta Managed Agents Web Fetch URL Source Only

- `BetaManagedAgentsWebFetchURLSourceOnly object`

  Only the named tools' results contribute URLs that may be fetched.

  - `type: "only"`

  - `tools: array of BetaManagedAgentsWebFetchURLSourceToolReference`

    The tools whose results contribute. Must contain 1 to 128 entries with unique names. An empty list is rejected; use "none" to exclude every tool's results.

    - `type: "tool_reference"`

      Must be "tool_reference".

    - `name: string`

      Name of the tool. Matching is exact and case-sensitive.

      minLength: 1, maxLength: 128
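
The `only` and `except` objects share one shape, so a single builder can check the documented limits before a request is sent. This is a client-side sketch: `tool_list_filter` and the tool name `lookup_docs` are hypothetical, and the error messages are not the API's.

```python
def tool_list_filter(kind: str, names: list) -> dict:
    """Hypothetical helper: build an "only" or "except" filter object."""
    if kind not in ("only", "except"):
        raise ValueError('kind must be "only" or "except"')
    # An empty list is rejected; at most 128 entries are allowed.
    if not 1 <= len(names) <= 128:
        raise ValueError("expected between 1 and 128 tool names")
    # Names must be unique; set() compares strings case-sensitively.
    if len(set(names)) != len(names):
        raise ValueError("tool names must be unique")
    if any(not 1 <= len(name) <= 128 for name in names):
        raise ValueError("each name must be 1 to 128 characters long")
    return {
        "type": kind,
        "tools": [{"type": "tool_reference", "name": name} for name in names],
    }


# "lookup_docs" is a hypothetical custom tool name.
only_docs = tool_list_filter("only", ["lookup_docs"])
```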

### Beta Managed Agents Web Fetch URL Source Shorthand

- `BetaManagedAgentsWebFetchURLSourceShorthand = "all" or "none"`

  String shorthand for a `url_sources` value whose only field is `type`: `"all"` means `{"type": "all"}` and `"none"` means `{"type": "none"}`.

  - `"all"`

  - `"none"`
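
Because the string and object forms are equivalent, a client comparing values may want to expand the shorthand first. A minimal sketch, where `to_object_form` is a hypothetical helper name:

```python
def to_object_form(value):
    """Hypothetical helper: expand "all"/"none" into the equivalent object."""
    if isinstance(value, str):
        if value not in ("all", "none"):
            raise ValueError('shorthand must be "all" or "none"')
        return {"type": value}
    # Values already in object form pass through unchanged.
    return value


print(to_object_form("none") == {"type": "none"})  # True
```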

### Beta Managed Agents Web Fetch URL Source Tool Filter

- `BetaManagedAgentsWebFetchURLSourceToolFilter = BetaManagedAgentsWebFetchURLSourceAll or BetaManagedAgentsWebFetchURLSourceNone or BetaManagedAgentsWebFetchURLSourceOnly or BetaManagedAgentsWebFetchURLSourceExcept`

  Which tools' results contribute URLs that may be fetched.

  - `BetaManagedAgentsWebFetchURLSourceAll object`

    Every URL from this source may be fetched. This is the default.

    - `type: "all"`

  - `BetaManagedAgentsWebFetchURLSourceNone object`

    This source contributes no URLs that may be fetched.

    - `type: "none"`

  - `BetaManagedAgentsWebFetchURLSourceOnly object`

    Only the named tools' results contribute URLs that may be fetched.

    - `type: "only"`

    - `tools: array of BetaManagedAgentsWebFetchURLSourceToolReference`

      The tools whose results contribute. Must contain 1 to 128 entries with unique names. An empty list is rejected; use "none" to exclude every tool's results.

      - `type: "tool_reference"`

        Must be "tool_reference".

      - `name: string`

        Name of the tool. Matching is exact and case-sensitive.

        minLength: 1, maxLength: 128

  - `BetaManagedAgentsWebFetchURLSourceExcept object`

    Every tool's results contribute URLs that may be fetched, except the named tools' results.

    - `type: "except"`

    - `tools: array of BetaManagedAgentsWebFetchURLSourceToolReference`

      The tools whose results do not contribute. Must contain 1 to 128 entries with unique names. An empty list is rejected; use "all" to include every tool's results.

      - `type: "tool_reference"`

        Must be "tool_reference".

      - `name: string`

        Name of the tool. Matching is exact and case-sensitive.

        minLength: 1, maxLength: 128
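
The four filter variants can be read as one predicate over a tool name. The sketch below models the documented semantics locally; `contributes_urls` and the tool names are hypothetical and do not describe how the server evaluates the filter.

```python
def contributes_urls(tool_filter: dict, tool_name: str) -> bool:
    """Hypothetical helper: does this tool's result contribute fetchable URLs?"""
    kind = tool_filter["type"]
    if kind == "all":
        return True
    if kind == "none":
        return False
    # Exact, case-sensitive lookup against the referenced tool names.
    named = tool_name in {ref["name"] for ref in tool_filter["tools"]}
    if kind == "only":
        return named
    if kind == "except":
        return not named
    raise ValueError(f"unknown filter type: {kind}")


# "read_email" is a hypothetical custom tool name.
skip_email = {"type": "except", "tools": [{"type": "tool_reference", "name": "read_email"}]}
print(contributes_urls(skip_email, "read_email"))  # False
print(contributes_urls(skip_email, "Read_Email"))  # True
```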

### Beta Managed Agents Web Fetch URL Source Tool Filter Params

- `BetaManagedAgentsWebFetchURLSourceToolFilterParams = BetaManagedAgentsWebFetchURLSourceShorthand or BetaManagedAgentsWebFetchURLSourceToolFilter`

  Which tools' results contribute URLs that may be fetched. Accepts the string "all" or "none", or an object whose `type` is "all", "none", "only", or "except". Responses use the object form.

  - `BetaManagedAgentsWebFetchURLSourceShorthand = "all" or "none"`

    String shorthand for a `url_sources` value whose only field is `type`: `"all"` means `{"type": "all"}` and `"none"` means `{"type": "none"}`.

    - `"all"`

    - `"none"`

  - `BetaManagedAgentsWebFetchURLSourceToolFilter = BetaManagedAgentsWebFetchURLSourceAll or BetaManagedAgentsWebFetchURLSourceNone or BetaManagedAgentsWebFetchURLSourceOnly or BetaManagedAgentsWebFetchURLSourceExcept`

    Which tools' results contribute URLs that may be fetched.

    - `BetaManagedAgentsWebFetchURLSourceAll object`

      Every URL from this source may be fetched. This is the default.

      - `type: "all"`

    - `BetaManagedAgentsWebFetchURLSourceNone object`

      This source contributes no URLs that may be fetched.

      - `type: "none"`

    - `BetaManagedAgentsWebFetchURLSourceOnly object`

      Only the named tools' results contribute URLs that may be fetched.

      - `type: "only"`

      - `tools: array of BetaManagedAgentsWebFetchURLSourceToolReference`

        The tools whose results contribute. Must contain 1 to 128 entries with unique names. An empty list is rejected; use "none" to exclude every tool's results.

        - `type: "tool_reference"`

          Must be "tool_reference".

        - `name: string`

          Name of the tool. Matching is exact and case-sensitive.

          minLength: 1, maxLength: 128

    - `BetaManagedAgentsWebFetchURLSourceExcept object`

      Every tool's results contribute URLs that may be fetched, except the named tools' results.

      - `type: "except"`

      - `tools: array of BetaManagedAgentsWebFetchURLSourceToolReference`

        The tools whose results do not contribute. Must contain 1 to 128 entries with unique names. An empty list is rejected; use "all" to include every tool's results.

        - `type: "tool_reference"`

          Must be "tool_reference".

        - `name: string`

          Name of the tool. Matching is exact and case-sensitive.

          minLength: 1, maxLength: 128

### Beta Managed Agents Web Fetch URL Source Tool Reference

- `BetaManagedAgentsWebFetchURLSourceToolReference object`

  Names one tool in an `only` or `except` list.

  - `type: "tool_reference"`

    Must be "tool_reference".

  - `name: string`

    Name of the tool. Matching is exact and case-sensitive.

    minLength: 1, maxLength: 128

### Beta Managed Agents Web Fetch URL Source User Input

- `BetaManagedAgentsWebFetchURLSourceUserInput = BetaManagedAgentsWebFetchURLSourceAll or BetaManagedAgentsWebFetchURLSourceNone`

  Whether URLs in the text of user messages may be fetched.

  - `BetaManagedAgentsWebFetchURLSourceAll object`

    Every URL from this source may be fetched. This is the default.

    - `type: "all"`

  - `BetaManagedAgentsWebFetchURLSourceNone object`

    This source contributes no URLs that may be fetched.

    - `type: "none"`

### Beta Managed Agents Web Fetch URL Source User Input Params

- `BetaManagedAgentsWebFetchURLSourceUserInputParams = BetaManagedAgentsWebFetchURLSourceShorthand or BetaManagedAgentsWebFetchURLSourceUserInput`

  Whether URLs in the text of user messages may be fetched. Accepts the string "all" or "none", or the object `{"type": "all"}` or `{"type": "none"}`. Responses use the object form.

  - `BetaManagedAgentsWebFetchURLSourceShorthand = "all" or "none"`

    String shorthand for a `url_sources` value whose only field is `type`: `"all"` means `{"type": "all"}` and `"none"` means `{"type": "none"}`.

    - `"all"`

    - `"none"`

  - `BetaManagedAgentsWebFetchURLSourceUserInput = BetaManagedAgentsWebFetchURLSourceAll or BetaManagedAgentsWebFetchURLSourceNone`

    Whether URLs in the text of user messages may be fetched.

    - `BetaManagedAgentsWebFetchURLSourceAll object`

      Every URL from this source may be fetched. This is the default.

      - `type: "all"`

    - `BetaManagedAgentsWebFetchURLSourceNone object`

      This source contributes no URLs that may be fetched.

      - `type: "none"`
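
Unlike the tool filters, `user_input` has no `only` or `except` variant, so every accepted value reduces to a yes or no answer. A minimal sketch, where `user_urls_allowed` is a hypothetical helper name:

```python
def user_urls_allowed(value) -> bool:
    """Hypothetical helper: may URLs in user messages be fetched?"""
    # Accept either the string shorthand or the object form.
    kind = value if isinstance(value, str) else value["type"]
    if kind not in ("all", "none"):
        raise ValueError('user_input accepts only "all" or "none"')
    return kind == "all"


print(user_urls_allowed("all"), user_urls_allowed({"type": "none"}))  # True False
```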

### Beta Managed Agents Web Fetch URL Sources

- `BetaManagedAgentsWebFetchURLSources object`

  Which sources contribute URLs the `web_fetch` tool may fetch. A null key means the value was not set, which allows every URL from that source.

  - `client_tool_results: BetaManagedAgentsWebFetchURLSourceToolFilter or null`

    Which custom tools' results contribute URLs that may be fetched. Null when not set, which allows every custom tool's results.

    - `BetaManagedAgentsWebFetchURLSourceAll object`

      Every URL from this source may be fetched. This is the default.

      - `type: "all"`

    - `BetaManagedAgentsWebFetchURLSourceNone object`

      This source contributes no URLs that may be fetched.

      - `type: "none"`

    - `BetaManagedAgentsWebFetchURLSourceOnly object`

      Only the named tools' results contribute URLs that may be fetched.

      - `type: "only"`

      - `tools: array of BetaManagedAgentsWebFetchURLSourceToolReference`

        The tools whose results contribute. Must contain 1 to 128 entries with unique names. An empty list is rejected; use "none" to exclude every tool's results.

        - `type: "tool_reference"`

          Must be "tool_reference".

        - `name: string`

          Name of the tool. Matching is exact and case-sensitive.

          minLength: 1, maxLength: 128

    - `BetaManagedAgentsWebFetchURLSourceExcept object`

      Every tool's results contribute URLs that may be fetched, except the named tools' results.

      - `type: "except"`

      - `tools: array of BetaManagedAgentsWebFetchURLSourceToolReference`

        The tools whose results do not contribute. Must contain 1 to 128 entries with unique names. An empty list is rejected; use "all" to include every tool's results.

        - `type: "tool_reference"`

          Must be "tool_reference".

        - `name: string`

          Name of the tool. Matching is exact and case-sensitive.

          minLength: 1, maxLength: 128

  - `server_tool_results: BetaManagedAgentsWebFetchURLSourceToolFilter or null`

    Which of the `web_search` and `web_fetch` tools' results contribute URLs that may be fetched. Null when not set, which allows both.

  - `user_input: BetaManagedAgentsWebFetchURLSourceUserInput or null`

    Whether URLs in the text of user messages may be fetched. Null when not set, which allows them.

    - `BetaManagedAgentsWebFetchURLSourceAll object`

      Every URL from this source may be fetched. This is the default.

    - `BetaManagedAgentsWebFetchURLSourceNone object`

      This source contributes no URLs that may be fetched.
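
When reading this object from a response, a null key is permissive rather than restrictive. The sketch below makes that explicit by replacing each null with `{"type": "all"}`; the sample JSON and `effective_sources` are illustrative assumptions.

```python
import json

# Illustrative response fragment, not captured from the API.
raw = '{"client_tool_results": {"type": "none"}, "server_tool_results": null, "user_input": null}'


def effective_sources(url_sources: dict) -> dict:
    """Hypothetical helper: treat an unset (null) key as allowing every URL."""
    keys = ("client_tool_results", "server_tool_results", "user_input")
    return {
        key: {"type": "all"} if url_sources[key] is None else url_sources[key]
        for key in keys
    }


resolved = effective_sources(json.loads(raw))
print(resolved["user_input"])  # {'type': 'all'}
```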

### Beta Managed Agents Web Fetch URL Sources Params

- `BetaManagedAgentsWebFetchURLSourcesParams object`

  Which sources contribute URLs the `web_fetch` tool may fetch. When `web_fetch` is limited to URLs the conversation has already shown the model (in a user message, a custom tool's result, or an earlier `web_search` or `web_fetch` result), each key narrows one of those sources and defaults to "all". Setting all three keys to "none" is rejected.

  - `client_tool_results: optional BetaManagedAgentsWebFetchURLSourceToolFilterParams or null`

    Which custom tools' results contribute URLs that may be fetched: "all" (the default), "none", or an `only` or `except` list. Each name in a list must be a custom tool in the same `tools` array.

    - `BetaManagedAgentsWebFetchURLSourceShorthand = "all" or "none"`

      String shorthand for a `url_sources` value whose only field is `type`: `"all"` means `{"type": "all"}` and `"none"` means `{"type": "none"}`.

      - `"all"`

      - `"none"`

    - `BetaManagedAgentsWebFetchURLSourceToolFilter = BetaManagedAgentsWebFetchURLSourceAll or BetaManagedAgentsWebFetchURLSourceNone or BetaManagedAgentsWebFetchURLSourceOnly or BetaManagedAgentsWebFetchURLSourceExcept`

      Which tools' results contribute URLs that may be fetched.

      - `BetaManagedAgentsWebFetchURLSourceAll object`

        Every URL from this source may be fetched. This is the default.

        - `type: "all"`

      - `BetaManagedAgentsWebFetchURLSourceNone object`

        This source contributes no URLs that may be fetched.

        - `type: "none"`

      - `BetaManagedAgentsWebFetchURLSourceOnly object`

        Only the named tools' results contribute URLs that may be fetched.

        - `type: "only"`

        - `tools: array of BetaManagedAgentsWebFetchURLSourceToolReference`

          The tools whose results contribute. Must contain 1 to 128 entries with unique names. An empty list is rejected; use "none" to exclude every tool's results.

          - `type: "tool_reference"`

            Must be "tool_reference".

          - `name: string`

            Name of the tool. Matching is exact and case-sensitive.

            minLength: 1, maxLength: 128

      - `BetaManagedAgentsWebFetchURLSourceExcept object`

        Every tool's results contribute URLs that may be fetched, except the named tools' results.

        - `type: "except"`

        - `tools: array of BetaManagedAgentsWebFetchURLSourceToolReference`

          The tools whose results do not contribute. Must contain 1 to 128 entries with unique names. An empty list is rejected; use "all" to include every tool's results.

          - `type: "tool_reference"`

            Must be "tool_reference".

          - `name: string`

            Name of the tool. Matching is exact and case-sensitive.

            minLength: 1, maxLength: 128

  - `server_tool_results: optional BetaManagedAgentsWebFetchURLSourceToolFilterParams or null`

    Which of the `web_search` and `web_fetch` tools' results contribute URLs that may be fetched: "all" (the default), "none", or an `only` or `except` list. Each name in a list must be "web_search" or "web_fetch".

  - `user_input: optional BetaManagedAgentsWebFetchURLSourceUserInputParams or null`

    Whether URLs in the text of user messages may be fetched: "all" (the default) or "none".

    - `BetaManagedAgentsWebFetchURLSourceShorthand = "all" or "none"`

      String shorthand for a `url_sources` value whose only field is `type`: `"all"` means `{"type": "all"}` and `"none"` means `{"type": "none"}`.

    - `BetaManagedAgentsWebFetchURLSourceUserInput = BetaManagedAgentsWebFetchURLSourceAll or BetaManagedAgentsWebFetchURLSourceNone`

      Whether URLs in the text of user messages may be fetched.

      - `BetaManagedAgentsWebFetchURLSourceAll object`

        Every URL from this source may be fetched. This is the default.

      - `BetaManagedAgentsWebFetchURLSourceNone object`

        This source contributes no URLs that may be fetched.
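
The cross-field rules above (not all three keys "none", server names limited to two tools, client names drawn from the custom tools) can be pre-checked on the client. A minimal sketch, in which a key that is not set defaults to "all"; `url_source_problems`, its messages, and the tool name `lookup_docs` are hypothetical.

```python
KEYS = ("client_tool_results", "server_tool_results", "user_input")


def url_source_problems(params: dict, custom_tool_names: set) -> list:
    """Hypothetical helper: list documented rules that `params` appears to break."""

    def kind(key):
        value = params.get(key)
        if value is None:  # a key that is not set defaults to "all"
            return "all"
        return value if isinstance(value, str) else value["type"]

    def names(key):
        value = params.get(key)
        tools = value.get("tools", []) if isinstance(value, dict) else []
        return {ref["name"] for ref in tools}

    problems = []
    if all(kind(key) == "none" for key in KEYS):
        problems.append('all three keys are "none"')
    if names("server_tool_results") - {"web_search", "web_fetch"}:
        problems.append("unknown server tool name")
    if names("client_tool_results") - custom_tool_names:
        problems.append("unknown custom tool name")
    return problems


# Allow only URLs found by web_search or typed by the user.
url_sources = {
    "client_tool_results": "none",
    "server_tool_results": {
        "type": "only",
        "tools": [{"type": "tool_reference", "name": "web_search"}],
    },
}
print(url_source_problems(url_sources, {"lookup_docs"}))  # []
```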

### Beta Managed Agents Web Search Tool Config

- `BetaManagedAgentsWebSearchToolConfig object`

  Configuration for the `web_search` tool.

  - `type: "web_search"`

  - `enabled: boolean`

  - `name: "web_search"`

  - `permission_policy: BetaManagedAgentsAlwaysAllowPolicy or BetaManagedAgentsAlwaysAskPolicy or BetaManagedAgentsAutoPolicy`

    Permission policy for tool execution.

    - `BetaManagedAgentsAlwaysAllowPolicy object`

      Tool calls are automatically approved without user confirmation.

      - `type: "always_allow"`

    - `BetaManagedAgentsAlwaysAskPolicy object`

      Tool calls require user confirmation before execution.

      - `type: "always_ask"`

    - `BetaManagedAgentsAutoPolicy object`

      The server evaluates each tool call individually, using the tool, its input, and the session content so far to judge whether the call is safe to execute or high-risk. A call judged safe evaluates to allow; a call judged high-risk evaluates to deny. If the server cannot reach a judgment, the call evaluates to ask, or to deny for some causes, such as the organization being out of credits or having reached a spend limit.

      - `type: "auto"`

  - `allowed_domains: optional array of string`

  - `blocked_domains: optional array of string`

  - `user_location: optional BetaManagedAgentsUserLocation or null`

    Approximate user location for search result localization.

    - `type: "approximate"`

      Location precision. Only "approximate" is supported.

    - `city: optional string or null`

      City name.

      minLength: 1, maxLength: 255

    - `country: optional string or null`

      Two-letter ISO 3166-1 country code, uppercase.

      pattern: ^[A-Z]{2}$

    - `region: optional string or null`

      Region or state name.

      minLength: 1, maxLength: 255

    - `timezone: optional string or null`

      IANA timezone identifier, e.g. "America/Los_Angeles".

      minLength: 1, maxLength: 255

### Beta Managed Agents Web Search Tool Config Params

- `BetaManagedAgentsWebSearchToolConfigParams object`

  Configuration override for the `web_search` tool.

  - `type: optional "web_search"`

  - `name: "web_search"`

    Must be "web_search".

  - `allowed_domains: optional array of string`

    Only return search results whose host is one of these domains or a subdomain of one. Each entry is a plain hostname like "docs.example.com" (no scheme or port; an optional path suffix is accepted). At most 64 entries; an empty list is rejected (omit the field instead). Cannot be combined with `blocked_domains`.

  - `blocked_domains: optional array of string`

    Never return search results whose host is one of these domains or a subdomain of one. Each entry is a plain hostname like "ads.example.com" (no scheme or port; an optional path suffix is accepted). At most 64 entries; an empty list is rejected (omit the field instead). Cannot be combined with `allowed_domains`.

  - `enabled: optional boolean or null`

    Whether this tool is enabled and available to Claude. Overrides the `default_config` setting.

  - `permission_policy: optional BetaManagedAgentsAlwaysAllowPolicy or BetaManagedAgentsAlwaysAskPolicy or BetaManagedAgentsAutoPolicy or null`

    Permission policy for this tool. Controls whether tool calls are auto-approved or require confirmation.

    - `BetaManagedAgentsAlwaysAllowPolicy object`

      Tool calls are automatically approved without user confirmation.

      - `type: "always_allow"`

    - `BetaManagedAgentsAlwaysAskPolicy object`

      Tool calls require user confirmation before execution.

      - `type: "always_ask"`

    - `BetaManagedAgentsAutoPolicy object`

      The server evaluates each tool call individually, using the tool, its input, and the session content so far to judge whether the call is safe to execute or high-risk. A call judged safe evaluates to allow; a call judged high-risk evaluates to deny. If the server cannot reach a judgment, the call evaluates to ask, or to deny for some causes, such as the organization being out of credits or having reached a spend limit.

      - `type: "auto"`

  - `user_location: optional BetaManagedAgentsUserLocation or null`

    Approximate user location for search result localization.

    - `type: "approximate"`

      Location precision. Only "approximate" is supported.

    - `city: optional string or null`

      City name.

      minLength: 1, maxLength: 255

    - `country: optional string or null`

      Two-letter ISO 3166-1 country code, uppercase.

      pattern: ^[A-Z]{2}$

    - `region: optional string or null`

      Region or state name.

      minLength: 1, maxLength: 255

    - `timezone: optional string or null`

      IANA timezone identifier, e.g. "America/Los_Angeles".

      minLength: 1, maxLength: 255
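
A sketch of a `web_search` override with a localized `user_location`, plus a local check of the domain-list and location constraints listed above. The field values are illustrative and `check_web_search_config` is a hypothetical helper, not part of any SDK.

```python
import re

# Illustrative values only.
web_search_config = {
    "name": "web_search",
    "blocked_domains": ["ads.example.com"],
    "permission_policy": {"type": "auto"},
    "user_location": {
        "type": "approximate",
        "city": "San Francisco",
        "region": "California",
        "country": "US",
        "timezone": "America/Los_Angeles",
    },
}


def check_web_search_config(config: dict) -> None:
    """Hypothetical helper: raise ValueError on a documented constraint violation."""
    if "allowed_domains" in config and "blocked_domains" in config:
        raise ValueError("allowed_domains and blocked_domains cannot be combined")
    for key in ("allowed_domains", "blocked_domains"):
        if key in config and not 1 <= len(config[key]) <= 64:
            raise ValueError(f"{key} must have 1 to 64 entries")
    location = config.get("user_location") or {}
    country = location.get("country")
    # Two uppercase letters, matching the documented pattern ^[A-Z]{2}$.
    if country is not None and not re.fullmatch(r"[A-Z]{2}", country):
        raise ValueError("country must be two uppercase letters")
    for key in ("city", "region", "timezone"):
        value = location.get(key)
        if value is not None and not 1 <= len(value) <= 255:
            raise ValueError(f"{key} must be 1 to 255 characters long")


check_web_search_config(web_search_config)
```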

### Beta Managed Agents Write Tool Config

- `BetaManagedAgentsWriteToolConfig object`

  Configuration for the write tool.

  - `type: "write"`

  - `enabled: boolean`

  - `name: "write"`

  - `permission_policy: BetaManagedAgentsAlwaysAllowPolicy or BetaManagedAgentsAlwaysAskPolicy or BetaManagedAgentsAutoPolicy`

    Permission policy for tool execution.

    - `BetaManagedAgentsAlwaysAllowPolicy object`

      Tool calls are automatically approved without user confirmation.

      - `type: "always_allow"`

    - `BetaManagedAgentsAlwaysAskPolicy object`

      Tool calls require user confirmation before execution.

      - `type: "always_ask"`

    - `BetaManagedAgentsAutoPolicy object`

      The server evaluates each tool call individually, using the tool, its input, and the session content so far to judge whether the call is safe to execute or high-risk. A call judged safe evaluates to allow; a call judged high-risk evaluates to deny. If the server cannot reach a judgment, the call evaluates to ask, or to deny for some causes, such as the organization being out of credits or having reached a spend limit.

      - `type: "auto"`
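
The three policies differ in which initial outcomes a tool call can have, which determines whether a client has to be ready to collect a confirmation. A minimal sketch of that mapping; `POSSIBLE_OUTCOMES`, `may_prompt_user`, and the sample config are hypothetical.

```python
# Hypothetical lookup table summarizing the policy descriptions above.
POSSIBLE_OUTCOMES = {
    "always_allow": {"allow"},
    "always_ask": {"ask"},
    "auto": {"allow", "deny", "ask"},
}


def may_prompt_user(tool_config: dict) -> bool:
    """Hypothetical helper: could a call to this tool require user confirmation?"""
    if not tool_config["enabled"]:
        return False
    return "ask" in POSSIBLE_OUTCOMES[tool_config["permission_policy"]["type"]]


write_config = {
    "type": "write",
    "name": "write",
    "enabled": True,
    "permission_policy": {"type": "auto"},
}
print(may_prompt_user(write_config))  # True
```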

### Beta Managed Agents Write Tool Config Params

- `BetaManagedAgentsWriteToolConfigParams object`

  Configuration override for the write tool.

  - `type: optional "write"`

  - `name: "write"`

    Must be "write".

  - `enabled: optional boolean or null`

    Whether this tool is enabled and available to Claude. Overrides the `default_config` setting.

  - `permission_policy: optional BetaManagedAgentsAlwaysAllowPolicy or BetaManagedAgentsAlwaysAskPolicy or BetaManagedAgentsAutoPolicy or null`

    Permission policy for this tool. Controls whether tool calls are auto-approved or require confirmation.

    - `BetaManagedAgentsAlwaysAllowPolicy object`

      Tool calls are automatically approved without user confirmation.

      - `type: "always_allow"`

    - `BetaManagedAgentsAlwaysAskPolicy object`

      Tool calls require user confirmation before execution.

      - `type: "always_ask"`

    - `BetaManagedAgentsAutoPolicy object`

      The server evaluates each tool call individually, using the tool, its input, and the session content so far to judge whether the call is safe to execute or high-risk. A call judged safe evaluates to allow; a call judged high-risk evaluates to deny. If the server cannot reach a judgment, the call evaluates to ask, or to deny for some causes, such as the organization being out of credits or having reached a spend limit.

      - `type: "auto"`
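
A sketch of a `write` override and of how its `enabled` value takes precedence over the default. An omitted `enabled` leaves the default in place; `resolve_enabled` and its `default_enabled` parameter are hypothetical stand-ins for the `default_config` setting.

```python
# Require confirmation for writes while leaving `enabled` to the default.
write_override = {"name": "write", "permission_policy": {"type": "always_ask"}}


def resolve_enabled(override: dict, default_enabled: bool) -> bool:
    """Hypothetical helper: a per-tool value wins over the default."""
    value = override.get("enabled")
    # Omitted means "inherit the default".
    return default_enabled if value is None else value


print(resolve_enabled(write_override, default_enabled=True))  # True
print(resolve_enabled({"name": "write", "enabled": False}, default_enabled=True))  # False
```

The check uses `is None` rather than truthiness so that an explicit `False` is not mistaken for an unset value.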

## Agents › Versions

### List Agent Versions

**GET** `/v1/agents/{agent_id}/versions`

List the versions of an agent.

#### Path parameters

- `agent_id: string`

  Agent ID to list versions for.

#### Query parameters

- `limit: optional number`

  Maximum results per page. Default 20, maximum 100.

  format: int32, maximum: 100

- `page: optional string`

  Opaque pagination cursor.

#### Headers

- `"anthropic-version": optional string`

  The version of the Claude API you want to use.

  Read more about versioning and our version history [here](https://platform.claude.com/docs/en/api/versioning?sdk=http).

- `"anthropic-beta": optional array of AnthropicBeta`

  This endpoint is in beta: requests must send `managed-agents-2026-04-01` in this header.

  - `string`

  - `"computer-use-2024-10-22"`

  - `"computer-use-2025-01-24"`

  - `"output-128k-2025-02-19"`

  - `"mcp-client-2025-04-04"`

  - `"mcp-client-2025-11-20"`

  - `"dev-full-thinking-2025-05-14"`

  - `"interleaved-thinking-2025-05-14"`

  - `"code-execution-2025-05-22"`

  - `"context-1m-2025-08-07"`

  - `"context-management-2025-06-27"`

  - `"model-context-window-exceeded-2025-08-26"`

  - `"fast-mode-2026-02-01"`

  - `"output-300k-2026-03-24"`

  - `"user-profiles-2026-03-24"`

  - `"user-profiles-2026-08-18"`

  - `"user-profiles-2026-09-04"`

  - `"advisor-tool-2026-03-01"`

  - `"managed-agents-2026-04-01"`

  - `"dreaming-2026-04-21"`

  - `"thinking-token-count-2026-05-13"`

  - `"server-side-fallback-2026-06-01"`

  - `"server-side-fallback-2026-07-01"`

  - `"fallback-credit-2026-06-01"`

  - `"fallback-credit-2026-07-01"`

  - `"agent-memory-2026-07-22"`

  - `"mid-conversation-tool-changes-2026-07-01"`

  - `"compact-2026-01-12"`

  - `"computer-use-2025-11-24"`

  - `"mcp-tunnels-2026-06-22"`

  - `"structured-outputs-2025-11-13"`

  - `"task-budgets-2026-03-13"`

  - `"thinking-display-updates-2026-08-18"`

  - `"mid-conversation-output-config-2026-07-01"`

  - `"thinking-binding-controls-2026-08-01"`

  - `"mid-conversation-system-clear-at-2026-08-21"`

  - `"compact-2026-09-04"`

  - `"inline-tools-2026-09-15"`

  - `"mcp-client-2026-09-15"`

  - `"ce-plugins-2026-09-01"`

  - `"spend-limit-reads-2026-09-26"`

  - `"telemetry-destinations-2026-08-11"`

  - `"webhooks-2026-10-07"`

  - `"admin-user-sign-out-2026-10-08"`

  - `"message-threads-2026-08-12"`

  - `"analytics-usage-cost-2026-08-24"`

  - `"experimental-claude-tag-2026-10-21"`

  - `"admin-ip-allowlist-2026-10-22"`

  - `"ce-claude-code-managed-settings-2026-10-06"`

  - `"ce-connectors-2026-09-16"`

  - `"ce-project-tags-2026-10-09"`

  - `"efs-2026-10-01"`

  - `"google-managed-data-controls-2026-09-01"`

  - `"mcp-client-2026-11-21"`

  - `"platform-efs-attestation-2026-11-05"`

  - `"resumption-2026-10-08"`

  - `"thinking-display-titles-2026-12-01"`

  - `"user-profiles-billing-2026-10-01"`

- `"anthropic-workspace-id": optional string`

  Optional header to select the Workspace for this request. The value is a Workspace ID (for example, `wrkspc_011CZkZaBF1tNoB5wlCeusgy`).

  Only needed for credentials that can act on more than one Workspace. A credential that belongs to a specific Workspace may omit it; if sent, it must match that Workspace.
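
A minimal sketch of how the path parameter, query parameters, and headers above fit together in one request. The function name, agent ID, and key are hypothetical placeholders. The block builds the request without sending it.

```python
from typing import Optional
from urllib.parse import quote, urlencode
from urllib.request import Request

BASE_URL = "https://api.anthropic.com"


def list_versions_request(
    agent_id: str,
    api_key: str,
    limit: int = 20,
    page: Optional[str] = None,
    workspace_id: Optional[str] = None,
) -> Request:
    """Hypothetical helper: build GET /v1/agents/{agent_id}/versions."""
    if limit > 100:
        raise ValueError("limit must be at most 100")
    query = {"limit": limit}
    if page is not None:
        query["page"] = page  # opaque cursor: pass it through unmodified
    headers = {
        "x-api-key": api_key,  # API-key authentication
        "anthropic-version": "2026-10-21",
        "anthropic-beta": "managed-agents-2026-04-01",  # required for this endpoint
    }
    if workspace_id is not None:
        headers["anthropic-workspace-id"] = workspace_id
    url = f"{BASE_URL}/v1/agents/{quote(agent_id, safe='')}/versions?{urlencode(query)}"
    return Request(url, headers=headers, method="GET")


# Placeholder ID and key.
request = list_versions_request("agent_example", "placeholder-key", limit=50)
print(request.full_url)  # https://api.anthropic.com/v1/agents/agent_example/versions?limit=50
```

Passing `request` to `urllib.request.urlopen` with a real agent ID and credential would send it.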

#### Returns

- `data: array of BetaManagedAgentsAgent`

  Agent versions.

  - `type: "agent"`

  - `id: string`

  - `archived_at: string or null`

    When the agent was archived. Null if not archived.

    format: date-time

  - `created_at: string`

    Creation time, as a timestamp in RFC 3339 format.

    format: date-time

  - `description: string or null`

  - `execution_identity: BetaManagedAgentsExecutionIdentity`

    Execution principal for runs of this agent. Always present; `{"type": "service_account"}` when runs carry no customer-named principal.

    - `BetaManagedAgentsAWSRoleExecutionIdentity object`

      An AWS IAM role principal as returned in API responses.

      - `type: "aws_role"`

      - `role_arn: string`

        The IAM role's ARN.

    - `BetaManagedAgentsServiceAccountExecutionIdentity object`

      The Anthropic-managed service account as returned in API responses.

      - `type: "service_account"`

  - `mcp_servers: array of BetaManagedAgentsMCPServerURLDefinition`

    - `type: "url"`

    - `name: string`

    - `url: string`

  - `metadata: map[string]`

  - `model: BetaManagedAgentsModelConfig`

    Model identifier and configuration.

    - `id: BetaManagedAgentsModel`

      The model that will power your agent.

      See [models](https://docs.anthropic.com/en/docs/models-overview) for additional details and options.

      - `"claude-opus-5-6"`

        Powerful intelligence for coding, knowledge work, and long-running agents

      - `"claude-sonnet-5-6"`

        Efficient model for coding and agents

      - `"claude-fable-5-2"`

        Built for the most ambitious work in coding, enterprise workflows, and the sciences

      - `"claude-haiku-5-5"`

        Fastest model for high-volume, real-time tasks

      - `"claude-sonnet-5-5"`

        Efficient model for coding and agents

      - `"claude-opus-5-5"`

        Powerful intelligence for coding, knowledge work, and long-running agents

      - `"claude-fable-5-1"`

        Frontier intelligence for ambitious tasks across coding, scientific discovery, and enterprise workflows

      - `"claude-sonnet-5"`

        Efficient model for coding and agents

      - `"claude-fable-5"`

        Next generation of intelligence for the hardest knowledge work and coding problems

      - `"claude-opus-5"`

        Powerful intelligence for long-running agents and coding

      - `"claude-opus-4-8"`

        Powerful intelligence for long-running agents and coding

      - `"claude-opus-4-7"`

        Powerful intelligence for long-running agents and coding

      - `"claude-opus-4-6"`

        Powerful intelligence for long-running agents and coding

      - `"claude-sonnet-4-6"`

        Best combination of speed and intelligence

      - `"claude-haiku-4-5"`

      - `"claude-haiku-4-5-20251001"`

      - `"claude-opus-4-5"`

        **Deprecated**: Will reach end-of-life on January 22, 2027. Please migrate to `claude-opus-5-5`. See [model deprecations](https://docs.anthropic.com/en/docs/resources/model-deprecations) for more information.

        Powerful intelligence for long-running agents and coding

      - `"claude-opus-4-5-20251101"`

        **Deprecated**: Will reach end-of-life on January 22, 2027. Please migrate to `claude-opus-5-5`. See [model deprecations](https://docs.anthropic.com/en/docs/resources/model-deprecations) for more information.

        Powerful intelligence for long-running agents and coding

      - `string`

    - `effort: optional BetaManagedAgentsEffortLow or BetaManagedAgentsEffortMedium or BetaManagedAgentsEffortHigh or 2 more`

      How hard Claude works on each inference call. One of `low`, `medium`, `high`, `xhigh`, or `max`. Always present; when not supplied, it resolves to the per-model default at save time.

      - `BetaManagedAgentsEffortLow object`

        Low effort. Favors latency over reasoning depth.

        - `type: "low"`

      - `BetaManagedAgentsEffortMedium object`

        Medium effort. Balances latency and reasoning depth.

        - `type: "medium"`

      - `BetaManagedAgentsEffortHigh object`

        High effort. Favors reasoning depth.

        - `type: "high"`

      - `BetaManagedAgentsEffortXHigh object`

        Extra-high effort. Not all models accept this level.

        - `type: "xhigh"`

      - `BetaManagedAgentsEffortMax object`

        Maximum effort. Favors reasoning depth over latency.

        - `type: "max"`

    - `inference_geo: optional string`

      Geographic region for model inference. When unset, requests fall back to the workspace's `default_inference_geo`.

    - `speed: optional "standard" or "fast"`

      Inference speed mode. `fast` provides significantly faster output token generation at premium pricing. Defaults to `standard`. Not all models support `fast`; invalid combinations are rejected at create time.

      - `"standard"`

      - `"fast"`

  - `multiagent: BetaManagedAgentsMultiagent or null`

    Multiagent orchestration configuration. Null when the agent is single-threaded.

    - `BetaManagedAgentsMultiagentCoordinator object`

      Resolved coordinator topology with a concrete agent roster.

      - `type: "coordinator"`

      - `agents: array of BetaManagedAgentsAgentReference or BetaManagedAgentsAdvisor`

        Agents the coordinator may spawn as session threads, each resolved to a specific version.

        - `BetaManagedAgentsAgentReference object`

          A resolved agent reference with a concrete version.

          - `type: "agent"`

          - `id: string`

          - `version: number`

            format: int32

        - `BetaManagedAgentsAdvisor object`

          Platform advisor roster entry: a model the session's primary thread may consult mid-turn.

          - `type: "advisor"`

          - `model: string`

            The advisor model ID.

    - `BetaManagedAgentsMultiagent20261001 object`

      Resolved multiagent configuration with three members (`advisor`, `subagents`, and `workflows`), each enabled or disabled independently.

      - `type: "multiagent_20261001"`

      - `advisor: BetaManagedAgentsMultiagentAdvisor`

        Whether the session's primary thread can consult an advisor model.

        - `BetaManagedAgentsMultiagentAdvisorEnabled object`

          The session's primary thread can consult `model` mid-turn.

          - `type: "enabled"`

          - `model: string`

            The advisor model ID.

        - `BetaManagedAgentsMultiagentAdvisorDisabled object`

          The agent has no advisor.

          - `type: "disabled"`

      - `subagents: BetaManagedAgentsMultiagentSubagents`

        Whether the agent can spawn session threads.

        - `BetaManagedAgentsMultiagentSubagentsEnabled object`

          The agent can spawn session threads.

          - `type: "enabled"`

          - `inline_agents: BetaManagedAgentsMultiagentInlineAgents`

            Whether the agent can define inline (unsaved) agents when it spawns session threads.

            - `BetaManagedAgentsMultiagentInlineAgentsEnabled object`

              The agent can define inline agents.

              - `type: "enabled"`

            - `BetaManagedAgentsMultiagentInlineAgentsDisabled object`

              The agent cannot define inline agents.

              - `type: "disabled"`

          - `predefined_agents: array of BetaManagedAgentsAgentReference`

            Saved agents that this agent can spawn as session threads, each resolved to a specific version.

            - `type: "agent"`

            - `id: string`

            - `version: number`

              format: int32

        - `BetaManagedAgentsMultiagentSubagentsDisabled object`

          The agent cannot spawn session threads.

          - `type: "disabled"`

      - `workflows: BetaManagedAgentsMultiagentWorkflows`

        Whether the agent can start workflow runs.

        - `BetaManagedAgentsMultiagentWorkflowsEnabled object`

          The agent can start workflow runs.

          - `type: "enabled"`

          - `inline_agents: BetaManagedAgentsMultiagentInlineAgents`

            Whether a run's plan can define inline agents, which are not saved.

          - `predefined_agents: array of BetaManagedAgentsAgentReference`

            Saved agents that a run's plan can use, each resolved to a specific version.

            - `type: "agent"`

            - `id: string`

            - `version: number`

              format: int32

        - `BetaManagedAgentsMultiagentWorkflowsDisabled object`

          The agent cannot start workflow runs.

          - `type: "disabled"`

  - `name: string`

  - `skills: array of BetaManagedAgentsAnthropicSkill or BetaManagedAgentsCustomSkill`

    - `BetaManagedAgentsAnthropicSkill object`

      A resolved Anthropic-managed skill.

      - `type: "anthropic"`

      - `skill_id: string`

      - `version: string`

    - `BetaManagedAgentsCustomSkill object`

      A resolved user-created custom skill.

      - `type: "custom"`

      - `skill_id: string`

      - `version: string`

  - `system: string or null`

  - `tools: array of BetaManagedAgentsAgentToolset20260401 or BetaManagedAgentsMCPToolset or BetaManagedAgentsCustomTool`

    - `BetaManagedAgentsAgentToolset20260401 object`

      - `type: "agent_toolset_20260401"`

      - `configs: array of BetaManagedAgentsAgentToolConfig`

        - `BetaManagedAgentsBashToolConfig object`

          Configuration for the bash tool.

          - `type: "bash"`

          - `enabled: boolean`

          - `name: "bash"`

          - `permission_policy: BetaManagedAgentsAlwaysAllowPolicy or BetaManagedAgentsAlwaysAskPolicy or BetaManagedAgentsAutoPolicy`

            Permission policy for tool execution.

            - `BetaManagedAgentsAlwaysAllowPolicy object`

              Tool calls are automatically approved without user confirmation.

              - `type: "always_allow"`

            - `BetaManagedAgentsAlwaysAskPolicy object`

              Tool calls require user confirmation before execution.

              - `type: "always_ask"`

            - `BetaManagedAgentsAutoPolicy object`

              The server decides each tool call individually. Based on the tool, its input, and the session content so far, it judges whether the call is safe to execute or high-risk: safe calls evaluate to allow, and high-risk calls evaluate to deny. If the server cannot reach a judgment, the call evaluates to ask, or to deny for some causes, such as when the organization is out of credits or has reached a spend limit.

              - `type: "auto"`

        - `BetaManagedAgentsEditToolConfig object`

          Configuration for the edit tool.

          - `type: "edit"`

          - `enabled: boolean`

          - `name: "edit"`

          - `permission_policy: BetaManagedAgentsAlwaysAllowPolicy or BetaManagedAgentsAlwaysAskPolicy or BetaManagedAgentsAutoPolicy`

            Permission policy for tool execution.

            - `BetaManagedAgentsAlwaysAllowPolicy object`

              Tool calls are automatically approved without user confirmation.

            - `BetaManagedAgentsAlwaysAskPolicy object`

              Tool calls require user confirmation before execution.

            - `BetaManagedAgentsAutoPolicy object`

              The server decides each tool call individually. Based on the tool, its input, and the session content so far, it judges whether the call is safe to execute or high-risk: safe calls evaluate to allow, and high-risk calls evaluate to deny. If the server cannot reach a judgment, the call evaluates to ask, or to deny for some causes, such as when the organization is out of credits or has reached a spend limit.

        - `BetaManagedAgentsReadToolConfig object`

          Configuration for the read tool.

          - `type: "read"`

          - `enabled: boolean`

          - `name: "read"`

          - `permission_policy: BetaManagedAgentsAlwaysAllowPolicy or BetaManagedAgentsAlwaysAskPolicy or BetaManagedAgentsAutoPolicy`

            Permission policy for tool execution.

            - `BetaManagedAgentsAlwaysAllowPolicy object`

              Tool calls are automatically approved without user confirmation.

            - `BetaManagedAgentsAlwaysAskPolicy object`

              Tool calls require user confirmation before execution.

            - `BetaManagedAgentsAutoPolicy object`

              The server decides each tool call individually. Based on the tool, its input, and the session content so far, it judges whether the call is safe to execute or high-risk: safe calls evaluate to allow, and high-risk calls evaluate to deny. If the server cannot reach a judgment, the call evaluates to ask, or to deny for some causes, such as when the organization is out of credits or has reached a spend limit.

        - `BetaManagedAgentsWriteToolConfig object`

          Configuration for the write tool.

          - `type: "write"`

          - `enabled: boolean`

          - `name: "write"`

          - `permission_policy: BetaManagedAgentsAlwaysAllowPolicy or BetaManagedAgentsAlwaysAskPolicy or BetaManagedAgentsAutoPolicy`

            Permission policy for tool execution.

            - `BetaManagedAgentsAlwaysAllowPolicy object`

              Tool calls are automatically approved without user confirmation.

            - `BetaManagedAgentsAlwaysAskPolicy object`

              Tool calls require user confirmation before execution.

            - `BetaManagedAgentsAutoPolicy object`

              The server decides each tool call individually. Based on the tool, its input, and the session content so far, it judges whether the call is safe to execute or high-risk: safe calls evaluate to allow, and high-risk calls evaluate to deny. If the server cannot reach a judgment, the call evaluates to ask, or to deny for some causes, such as when the organization is out of credits or has reached a spend limit.

        - `BetaManagedAgentsGlobToolConfig object`

          Configuration for the glob tool.

          - `type: "glob"`

          - `enabled: boolean`

          - `name: "glob"`

          - `permission_policy: BetaManagedAgentsAlwaysAllowPolicy or BetaManagedAgentsAlwaysAskPolicy or BetaManagedAgentsAutoPolicy`

            Permission policy for tool execution.

            - `BetaManagedAgentsAlwaysAllowPolicy object`

              Tool calls are automatically approved without user confirmation.

            - `BetaManagedAgentsAlwaysAskPolicy object`

              Tool calls require user confirmation before execution.

            - `BetaManagedAgentsAutoPolicy object`

              The server decides each tool call individually. Based on the tool, its input, and the session content so far, it judges whether the call is safe to execute or high-risk: safe calls evaluate to allow, and high-risk calls evaluate to deny. If the server cannot reach a judgment, the call evaluates to ask, or to deny for some causes, such as when the organization is out of credits or has reached a spend limit.

        - `BetaManagedAgentsGrepToolConfig object`

          Configuration for the grep tool.

          - `type: "grep"`

          - `enabled: boolean`

          - `name: "grep"`

          - `permission_policy: BetaManagedAgentsAlwaysAllowPolicy or BetaManagedAgentsAlwaysAskPolicy or BetaManagedAgentsAutoPolicy`

            Permission policy for tool execution.

            - `BetaManagedAgentsAlwaysAllowPolicy object`

              Tool calls are automatically approved without user confirmation.

            - `BetaManagedAgentsAlwaysAskPolicy object`

              Tool calls require user confirmation before execution.

            - `BetaManagedAgentsAutoPolicy object`

              The server decides each tool call individually. Based on the tool, its input, and the session content so far, it judges whether the call is safe to execute or high-risk: safe calls evaluate to allow, and high-risk calls evaluate to deny. If the server cannot reach a judgment, the call evaluates to ask, or to deny for some causes, such as when the organization is out of credits or has reached a spend limit.

        - `BetaManagedAgentsWebFetchToolConfig object`

          Configuration for the `web_fetch` tool.

          - `type: "web_fetch"`

          - `enabled: boolean`

          - `name: "web_fetch"`

          - `permission_policy: BetaManagedAgentsAlwaysAllowPolicy or BetaManagedAgentsAlwaysAskPolicy or BetaManagedAgentsAutoPolicy`

            Permission policy for tool execution.

            - `BetaManagedAgentsAlwaysAllowPolicy object`

              Tool calls are automatically approved without user confirmation.

            - `BetaManagedAgentsAlwaysAskPolicy object`

              Tool calls require user confirmation before execution.

            - `BetaManagedAgentsAutoPolicy object`

              The server decides each tool call individually. Based on the tool, its input, and the session content so far, it judges whether the call is safe to execute or high-risk: safe calls evaluate to allow, and high-risk calls evaluate to deny. If the server cannot reach a judgment, the call evaluates to ask, or to deny for some causes, such as when the organization is out of credits or has reached a spend limit.

          - `url_sources: BetaManagedAgentsWebFetchURLSources or null`

            Which sources contribute URLs the tool may fetch, always in the object form. Null when not set, which allows every source.

            - `client_tool_results: BetaManagedAgentsWebFetchURLSourceToolFilter or null`

              Which custom tools' results contribute URLs that may be fetched. Null when not set, which allows every custom tool's results.

              - `BetaManagedAgentsWebFetchURLSourceAll object`

                Every URL from this source may be fetched. This is the default.

                - `type: "all"`

              - `BetaManagedAgentsWebFetchURLSourceNone object`

                This source contributes no URLs that may be fetched.

                - `type: "none"`

              - `BetaManagedAgentsWebFetchURLSourceOnly object`

                Only the named tools' results contribute URLs that may be fetched.

                - `type: "only"`

                - `tools: array of BetaManagedAgentsWebFetchURLSourceToolReference`

                  The tools whose results contribute. Between 1 and 128 entries, each with a unique name. An empty list is rejected; use the `none` type to exclude every tool's results.

                  - `type: "tool_reference"`

                    Must be "tool_reference".

                  - `name: string`

                    Name of the tool. Matching is exact and case-sensitive.

                    minLength: 1, maxLength: 128

              - `BetaManagedAgentsWebFetchURLSourceExcept object`

                Results from every tool except the named tools contribute URLs that may be fetched.

                - `type: "except"`

                - `tools: array of BetaManagedAgentsWebFetchURLSourceToolReference`

                  The tools whose results do not contribute. Between 1 and 128 entries, each with a unique name. An empty list is rejected; use the `all` type to include every tool's results.

                  - `type: "tool_reference"`

                    Must be "tool_reference".

                  - `name: string`

                    Name of the tool. Matching is exact and case-sensitive.

                    minLength: 1, maxLength: 128

            - `server_tool_results: BetaManagedAgentsWebFetchURLSourceToolFilter or null`

              Which server tools' results (`web_search`, `web_fetch`) contribute URLs that may be fetched. Null when not set, which allows both.

            - `user_input: BetaManagedAgentsWebFetchURLSourceUserInput or null`

              Whether URLs in the text of user messages may be fetched. Null when not set, which allows them.

              - `BetaManagedAgentsWebFetchURLSourceAll object`

                Every URL from this source may be fetched. This is the default.

              - `BetaManagedAgentsWebFetchURLSourceNone object`

                This source contributes no URLs that may be fetched.

          - `allowed_domains: optional array of string`

          - `blocked_domains: optional array of string`

          - `max_content_tokens: optional number or null`

            format: int32

        - `BetaManagedAgentsWebSearchToolConfig object`

          Configuration for the `web_search` tool.

          - `type: "web_search"`

          - `enabled: boolean`

          - `name: "web_search"`

          - `permission_policy: BetaManagedAgentsAlwaysAllowPolicy or BetaManagedAgentsAlwaysAskPolicy or BetaManagedAgentsAutoPolicy`

            Permission policy for tool execution.

            - `BetaManagedAgentsAlwaysAllowPolicy object`

              Tool calls are automatically approved without user confirmation.

            - `BetaManagedAgentsAlwaysAskPolicy object`

              Tool calls require user confirmation before execution.

            - `BetaManagedAgentsAutoPolicy object`

              The server decides each tool call individually. Based on the tool, its input, and the session content so far, it judges whether the call is safe to execute or high-risk: safe calls evaluate to allow, and high-risk calls evaluate to deny. If the server cannot reach a judgment, the call evaluates to ask, or to deny for some causes, such as when the organization is out of credits or has reached a spend limit.

          - `allowed_domains: optional array of string`

          - `blocked_domains: optional array of string`

          - `user_location: optional BetaManagedAgentsUserLocation or null`

            Approximate user location for search result localization.

            - `type: "approximate"`

              Location precision. Only "approximate" is supported.

            - `city: optional string or null`

              City name.

              minLength: 1, maxLength: 255

            - `country: optional string or null`

              Two-letter ISO 3166-1 country code, uppercase.

              pattern: ^[A-Z]{2}$

            - `region: optional string or null`

              Region or state name.

              minLength: 1, maxLength: 255

            - `timezone: optional string or null`

              IANA timezone identifier, e.g. "America/Los_Angeles".

              minLength: 1, maxLength: 255

      - `default_config: BetaManagedAgentsAgentToolsetDefaultConfig`

        Resolved default configuration for agent tools.

        - `enabled: boolean`

        - `permission_policy: BetaManagedAgentsAlwaysAllowPolicy or BetaManagedAgentsAlwaysAskPolicy or BetaManagedAgentsAutoPolicy`

          Permission policy for tool execution.

          - `BetaManagedAgentsAlwaysAllowPolicy object`

            Tool calls are automatically approved without user confirmation.

          - `BetaManagedAgentsAlwaysAskPolicy object`

            Tool calls require user confirmation before execution.

          - `BetaManagedAgentsAutoPolicy object`

            The server decides each tool call individually. Based on the tool, its input, and the session content so far, it judges whether the call is safe to execute or high-risk: safe calls evaluate to allow, and high-risk calls evaluate to deny. If the server cannot reach a judgment, the call evaluates to ask, or to deny for some causes, such as when the organization is out of credits or has reached a spend limit.

    - `BetaManagedAgentsMCPToolset object`

      - `type: "mcp_toolset"`

      - `configs: array of BetaManagedAgentsMCPToolConfig`

        - `enabled: boolean`

        - `name: string`

        - `permission_policy: BetaManagedAgentsAlwaysAllowPolicy or BetaManagedAgentsAlwaysAskPolicy or BetaManagedAgentsAutoPolicy`

          Permission policy for tool execution.

          - `BetaManagedAgentsAlwaysAllowPolicy object`

            Tool calls are automatically approved without user confirmation.

          - `BetaManagedAgentsAlwaysAskPolicy object`

            Tool calls require user confirmation before execution.

          - `BetaManagedAgentsAutoPolicy object`

            The server decides each tool call individually. Based on the tool, its input, and the session content so far, it judges whether the call is safe to execute or high-risk: safe calls evaluate to allow, and high-risk calls evaluate to deny. If the server cannot reach a judgment, the call evaluates to ask, or to deny for some causes, such as when the organization is out of credits or has reached a spend limit.

      - `default_config: BetaManagedAgentsMCPToolsetDefaultConfig`

        Resolved default configuration for all tools from an MCP server.

        - `enabled: boolean`

        - `permission_policy: BetaManagedAgentsAlwaysAllowPolicy or BetaManagedAgentsAlwaysAskPolicy or BetaManagedAgentsAutoPolicy`

          Permission policy for tool execution.

          - `BetaManagedAgentsAlwaysAllowPolicy object`

            Tool calls are automatically approved without user confirmation.

          - `BetaManagedAgentsAlwaysAskPolicy object`

            Tool calls require user confirmation before execution.

          - `BetaManagedAgentsAutoPolicy object`

            The server decides each tool call individually. Based on the tool, its input, and the session content so far, it judges whether the call is safe to execute or high-risk: safe calls evaluate to allow, and high-risk calls evaluate to deny. If the server cannot reach a judgment, the call evaluates to ask, or to deny for some causes, such as when the organization is out of credits or has reached a spend limit.

      - `mcp_server_name: string`

    - `BetaManagedAgentsCustomTool object`

      A custom tool as returned in API responses.

      - `type: "custom"`

      - `description: string`

      - `input_schema: BetaManagedAgentsCustomToolInputSchema`

        JSON Schema for custom tool input parameters.

        - `type: "object"`

        - `properties: optional map[unknown] or null`

        - `required: optional array of string or null`

      - `name: string`

      - `permission_policy: optional BetaManagedAgentsAlwaysAllowPolicy or BetaManagedAgentsAlwaysAskPolicy or BetaManagedAgentsAutoPolicy`

        Permission policy for this tool. May be absent when none was set, which is equivalent to `always_allow`.

        - `BetaManagedAgentsAlwaysAllowPolicy object`

          Tool calls are automatically approved without user confirmation.

        - `BetaManagedAgentsAlwaysAskPolicy object`

          Tool calls require user confirmation before execution.

        - `BetaManagedAgentsAutoPolicy object`

          The server decides each tool call individually. Based on the tool, its input, and the session content so far, it judges whether the call is safe to execute or high-risk: safe calls evaluate to allow, and high-risk calls evaluate to deny. If the server cannot reach a judgment, the call evaluates to ask, or to deny for some causes, such as when the organization is out of credits or has reached a spend limit.

  - `updated_at: string`

    A timestamp in RFC 3339 format.

    format: date-time

  - `version: number`

    The agent's current version. Starts at 1 and increments when the agent is modified.

    format: int32

- `next_page: optional string or null`

  Opaque cursor for the next page. Null when there are no more results.
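
The `url_sources` tool filters described above (`all`, `none`, `only`, `except`, or null) can be easier to read as code. The following is a minimal sketch of those documented rules, not the server's implementation. The function `tool_contributes_urls` and the tool name `lookup_docs` are hypothetical.

```bash
# Hypothetical helper (not part of the API) that mirrors the documented filter rules.
# Usage: tool_contributes_urls FILTER_TYPE TOOL_NAME [LISTED_NAME...]
# Exit status 0 means the tool's results contribute URLs that may be fetched.
tool_contributes_urls() {
  local filter_type="$1" tool="$2" listed=false name
  shift 2

  # Names are compared exactly, so the match is case-sensitive.
  for name in "$@"; do
    if [ "$name" = "$tool" ]; then listed=true; fi
  done

  case "$filter_type" in
    null | all) return 0 ;;            # an unset filter allows every tool
    none) return 1 ;;                  # no tool contributes
    only) [ "$listed" = true ] ;;      # the tool must be in the list
    except) [ "$listed" = false ] ;;   # the tool must not be in the list
    *) echo "unknown filter type: $filter_type" >&2; return 2 ;;
  esac
}

# "lookup_docs" is a hypothetical custom tool name.
if tool_contributes_urls only lookup_docs lookup_docs; then echo allowed; fi   # prints "allowed"
if ! tool_contributes_urls only Lookup_Docs lookup_docs; then echo blocked; fi # prints "blocked"
```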

#### Example

```bash
curl https://api.anthropic.com/v1/agents/$AGENT_ID/versions \
    -H 'anthropic-version: 2026-10-21' \
    -H 'anthropic-beta: managed-agents-2026-04-01' \
    -H "Authorization: Bearer $ANTHROPIC_API_KEY"
```
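
The request above returns a single page. A minimal sketch of following `next_page` until it is null might look like this, assuming `jq` is installed and assuming the cursor is passed back in a query parameter named `page` (check the endpoint's query parameters to confirm). The function name `list_agent_versions` is hypothetical.

```bash
# Hypothetical helper: prints every version of an agent, one JSON object per line.
list_agent_versions() {
  local agent_id="$1" cursor="" body

  while :; do
    # Assumption: the cursor is sent as the "page" query parameter.
    if [ -n "$cursor" ]; then
      set -- --get --data-urlencode "page=$cursor"
    else
      set --
    fi

    body=$(curl --silent --show-error --fail "$@" \
      "https://api.anthropic.com/v1/agents/$agent_id/versions" \
      -H 'anthropic-version: 2026-10-21' \
      -H 'anthropic-beta: managed-agents-2026-04-01' \
      -H "Authorization: Bearer $ANTHROPIC_API_KEY") || return 1

    printf '%s\n' "$body" | jq -c '.data[]'

    # A null or absent next_page yields an empty string, which ends the loop.
    cursor=$(printf '%s\n' "$body" | jq -r '.next_page // empty')
    [ -n "$cursor" ] || break
  done
}
```

Call it as `list_agent_versions "$AGENT_ID"`. Because the cursor is opaque, the sketch URL-encodes it and otherwise passes it back unchanged.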

##### Response (200)

```json
{
  "data": [
    {
      "id": "agent_011CZkYpogX7uDKUyvBTophP",
      "archived_at": null,
      "created_at": "2026-03-15T10:00:00Z",
      "description": "A general-purpose starter agent.",
      "execution_identity": {
        "type": "service_account"
      },
      "mcp_servers": [
        {
          "name": "example-mcp",
          "type": "url",
          "url": "https://example-server.modelcontextprotocol.io/sse"
        }
      ],
      "metadata": {
        "foo": "bar"
      },
      "model": {
        "id": "claude-opus-5-5",
        "effort": {
          "type": "low"
        },
        "inference_geo": "inference_geo",
        "speed": "standard"
      },
      "multiagent": null,
      "name": "My First Agent",
      "skills": [
        {
          "skill_id": "xlsx",
          "type": "anthropic",
          "version": "1"
        },
        {
          "skill_id": "skill_011CZkZFNu9hAbo3jZPRgTmx",
          "type": "custom",
          "version": "2"
        }
      ],
      "system": "You are a general-purpose agent that can research, write code, run commands, and use connected tools to complete the user's task end to end.",
      "tools": [
        {
          "configs": [],
          "default_config": {
            "enabled": true,
            "permission_policy": {
              "type": "always_ask"
            }
          },
          "type": "agent_toolset_20260401"
        }
      ],
      "type": "agent",
      "updated_at": "2026-03-15T10:00:00Z",
      "version": 1
    }
  ],
  "next_page": "next_page"
}
```
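
To audit permission policies across versions, a response like the one above can be flattened into one row per policy. This is a rough sketch that assumes `jq` is installed; the function name `summarize_tool_policies` is hypothetical. It reports each toolset's `default_config` and per-tool `configs` as separate rows, and treats a custom tool with no `permission_policy` as `always_allow`.

```bash
# Hypothetical helper: reads a versions response on stdin and prints
# tab-separated rows of version, tool or toolset name, and policy type.
summarize_tool_policies() {
  jq -r '
    .data[]
    | .version as $v
    | .tools[]
    | if .type == "custom" then
        # A missing policy on a custom tool means always_allow.
        [$v, .name, (.permission_policy.type // "always_allow")]
      else
        # One row for the toolset default, then one row per configured tool.
        [$v, "\(.mcp_server_name // .type) (default)", .default_config.permission_policy.type],
        (.configs[] | [$v, .name, .permission_policy.type])
      end
    | @tsv'
}
```

For the sample response, this prints one row containing `1`, `agent_toolset_20260401 (default)`, and `always_ask`, because `configs` is empty.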

#### Example (Claude Platform on AWS)

```bash
curl https://aws-external-anthropic.$AWS_REGION.api.aws/v1/agents/$AGENT_ID/versions \
    -H 'anthropic-version: 2026-10-21' \
    -H 'anthropic-beta: managed-agents-2026-04-01' \
    --aws-sigv4 "aws:amz:$AWS_REGION:aws-external-anthropic" \
    --user "$AWS_ACCESS_KEY_ID:$AWS_SECRET_ACCESS_KEY" \
    -H "x-amz-security-token: $AWS_SESSION_TOKEN" \
    -H "anthropic-workspace-id: $ANTHROPIC_AWS_WORKSPACE_ID"
```
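
A session token exists only for temporary AWS credentials. A minimal sketch that sends `x-amz-security-token` only when `AWS_SESSION_TOKEN` is set could look like this, assuming your setup permits long-term access keys for this endpoint. The function name `list_versions_aws` is hypothetical.

```bash
# Hypothetical wrapper around the request above.
# Assumption: credentials without a session token are accepted for this endpoint.
list_versions_aws() {
  local agent_id="$1"

  # Reuse the positional parameters to hold the optional header.
  set --
  if [ -n "${AWS_SESSION_TOKEN:-}" ]; then
    set -- -H "x-amz-security-token: $AWS_SESSION_TOKEN"
  fi

  curl "https://aws-external-anthropic.$AWS_REGION.api.aws/v1/agents/$agent_id/versions" \
    -H 'anthropic-version: 2026-10-21' \
    -H 'anthropic-beta: managed-agents-2026-04-01' \
    --aws-sigv4 "aws:amz:$AWS_REGION:aws-external-anthropic" \
    --user "$AWS_ACCESS_KEY_ID:$AWS_SECRET_ACCESS_KEY" \
    -H "anthropic-workspace-id: $ANTHROPIC_AWS_WORKSPACE_ID" \
    "$@"
}
```

The `--aws-sigv4` option requires curl 7.75.0 or later.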

#### Example (Google Cloud, Anthropic managed)

```bash
curl https://claude.googleapis.com/v1/projects/$ANTHROPIC_GOOGLE_CLOUD_PROJECT/locations/global/workspaces/$ANTHROPIC_GOOGLE_CLOUD_WORKSPACE_ID/invoke/v1/agents/$AGENT_ID/versions \
    -H 'anthropic-version: 2026-10-21' \
    -H 'anthropic-beta: managed-agents-2026-04-01' \
    -H "Authorization: Bearer $(gcloud auth application-default print-access-token)"
```
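
In the request above, the shell still runs `curl` even if the inline `gcloud` command fails. One way to stop early is to fetch the token first, as in this minimal sketch. The function name `list_versions_gcp` is hypothetical.

```bash
# Hypothetical wrapper around the request above.
list_versions_gcp() {
  local agent_id="$1" token base

  # Assign separately from "local" so the exit status of gcloud is not masked.
  token=$(gcloud auth application-default print-access-token) || {
    echo "could not obtain an access token" >&2
    return 1
  }

  base="https://claude.googleapis.com/v1/projects/$ANTHROPIC_GOOGLE_CLOUD_PROJECT/locations/global/workspaces/$ANTHROPIC_GOOGLE_CLOUD_WORKSPACE_ID/invoke"

  curl "$base/v1/agents/$agent_id/versions" \
    -H 'anthropic-version: 2026-10-21' \
    -H 'anthropic-beta: managed-agents-2026-04-01' \
    -H "Authorization: Bearer $token"
}
```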