---
title: Analytics
url: https://platform.claude.com/docs/en/api/beta/organization/analytics
---

# Analytics

## Domain types

### Beta Analytics Actor

- `BetaAnalyticsActor = BetaAnalyticsReportUserActor or BetaAnalyticsServiceAccountActor or BetaAnalyticsFederatedActor or BetaAnalyticsAPIActor`

  - `BetaAnalyticsReportUserActor object`

    - `type: "user_actor"`

      Actor type. Always `"user_actor"`.

    - `deleted: boolean`

      True when the account has been deleted, or when the user is no longer a member of the organization or its associated organizations (for example, their membership was removed or they were deprovisioned via your identity provider). `email_address` and `name` follow the rules described on those fields. The `user_id` is still populated for reconciliation.

    - `email_address: string or null`

      The user's current email address. Null when the account has been deleted and for system-minted service accounts. For users who are no longer members of the organization, it is usually still populated but can be withheld (null).

    - `name: string or null`

      The user's current full name. `"Deleted User"` when the account has been deleted, or when the user is no longer a member and the organization hides removed users' names. Otherwise null when the user has not set one, or when `email_address` is withheld.

    - `user_id: string`

      Tagged user ID.

  - `BetaAnalyticsServiceAccountActor object`

    - `type: "service_account_actor"`

    - `service_account_id: string`

      Tagged service account ID.

  - `BetaAnalyticsFederatedActor object`

    - `type: "federated_actor"`

    - `provider: BetaAnalyticsFederatedActorProvider`

      The trusted provider that asserted the caller's identity.

      - `BetaAnalyticsFederatedActorAWSProvider object`

        - `type: "aws"`

        - `account_id: string`

          The AWS account the organization is bound to.

        - `signed_principal: string`

          The AWS-signed ARN of the IAM principal that made the requests.

      - `BetaAnalyticsFederatedActorAzureProvider object`

        - `type: "azure"`

        - `subscription_id: string`

          The Azure subscription the organization is bound to.

      - `BetaAnalyticsFederatedActorGCPProvider object`

        - `type: "gcp"`

        - `project_number: string`

          The Google Cloud project the organization is bound to.

      - `BetaAnalyticsFederatedActorOIDCProvider object`

        - `type: "oidc"`

        - `issuer: string or null`

          The federation issuer's URL.

    - `subject: string or null`

      The provider's identifier for the caller: on `aws`, the IAM principal ARN (one role is one actor across its sessions); on `gcp`, the caller's IAM principal identifier as Google Cloud reports it, such as `serviceAccount:<email>`, `user:<email>`, or a `principal://...` URI.

  - `BetaAnalyticsAPIActor object`

    - `type: "api_actor"`

    - `api_key_id: string`

      Tagged API key ID.
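
Because each actor variant carries a different identifier field, a client usually branches on `type` before joining rows. The following is a minimal sketch, assuming an actor has already been parsed from JSON into a dict. The helper names `actor_key` and `user_label`, the sample IDs, and the choice of key for federated actors are illustrative assumptions, not part of the API.

```python
def actor_key(actor: dict) -> tuple:
    """Hypothetical helper: build a hashable key from the variant's ID field."""
    kind = actor["type"]
    if kind == "user_actor":
        # user_id stays populated even when the user is deleted.
        return (kind, actor["user_id"])
    if kind == "service_account_actor":
        return (kind, actor["service_account_id"])
    if kind == "api_actor":
        return (kind, actor["api_key_id"])
    if kind == "federated_actor":
        provider = actor["provider"]
        # Assumption: provider type, issuer (OIDC only), and subject together
        # identify the caller. Callers with a null subject share one key.
        return (kind, provider["type"], provider.get("issuer"), actor["subject"])
    raise ValueError(f"unknown actor type: {kind}")


def user_label(actor: dict) -> str:
    """Hypothetical helper: fall back from name to email to user_id."""
    return actor["name"] or actor["email_address"] or actor["user_id"]


# Made-up actor: a former member whose email (and so name) is withheld.
former_member = {
    "type": "user_actor",
    "deleted": True,
    "email_address": None,
    "name": None,
    "user_id": "user_example",
}
print(user_label(former_member))  # user_example
```

Keying on the tagged ID rather than `name` or `email_address` keeps rows joinable after those fields become null or `"Deleted User"`.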

### Beta Analytics Actor Type

- `BetaAnalyticsActorType = "api_actor" or "federated_actor" or "service_account_actor" or "user_actor"`

  Kind of identity a row's usage is attributed to.

  - `"api_actor"`

  - `"federated_actor"`

  - `"service_account_actor"`

  - `"user_actor"`

### Beta Analytics API Actor

- `BetaAnalyticsAPIActor object`

  - `type: "api_actor"`

  - `api_key_id: string`

    Tagged API key ID.

### Beta Analytics Artifact Activity

- `BetaAnalyticsArtifactActivity object`

  Artifact-creation activity for one (`artifact_type`, `is_shared`) bucket
  on a given day.

  The buckets form a small, finite grid: the canonical MIME type (8 values,
  including `other`) crossed with shared versus private. The response is
  therefore the full set of non-empty buckets, not a ranked or paginated list.
  Claude Code and Cowork artifacts report under `text/html` and are counted
  from 2026-08-17 onward; earlier days contain claude.ai chat artifacts only.
  With `group_by[]` set to `product`, `user_id`, or `rbac_group_id`, each row
  is further split by the flat group keys, and counts are scoped to that cut.

  - `artifact_type: string`

    Canonical artifact MIME type (e.g. `text/markdown`, `application/vnd.ant.react`, `image/svg+xml`), or `other`. Claude Code and Cowork artifacts report as `text/html`.

  - `artifacts_created_count: number`

    Number of artifacts created in this bucket on the requested day.

  - `distinct_user_count: number`

    Number of distinct users who created artifacts in this bucket on the requested day.

  - `is_shared: boolean`

    Whether the artifacts in this bucket have ever been shared. A Claude Code or Cowork artifact counts as shared once anyone beyond its creator may open it: named members, the whole organization, or anyone with the link.

  - `published_artifacts_created_count: number`

    Number of artifacts in this bucket that have been published (for Claude Code and Cowork artifacts, open to anyone with the link). Never exceeds `artifacts_created_count`.

  - `product: optional string or null`

    Product that produced this row's activity: one of `chat`, `claude_code`, `cowork`, `office_agent`, or `chat_cowork_unified` (Chat and Cowork unified). These are the canonical Cost & Usage product names; an `office_agent` row's per-surface breakdown is in its `office_metrics`. Present only when the request grouped by `product`.

    On `/plugins`, only `cowork`, `claude_code`, and `chat_cowork_unified` occur (the only surfaces with plugin attribution). On `/artifacts`, only `chat`, `claude_code`, `cowork`, and `chat_cowork_unified` occur (the surfaces that create artifacts). `/apps/chat/projects` does not support the product dimension; a `product` entry in `group_by[]` or `filter[]` there is rejected.

  - `rbac_group_id: optional string or null`

    Tagged RBAC group identifier (`rbac_group_...`), matching the spend-limits API spelling. Present only when the request grouped by `rbac_group_id`.

  - `rbac_group_name: optional string or null`

    Resolved RBAC group display name, alongside `rbac_group_id` when name resolution is available. Null if the group has been deleted or its name could not be resolved; `rbac_group_id` remains the stable key.

  - `user_id: optional string or null`

    Tagged user identifier (e.g. `user_...`). Present only when the request grouped by `user_id`.
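
Since the response lists every non-empty (`artifact_type`, `is_shared`) bucket, per-type totals can be rebuilt on the client. The sketch below assumes ungrouped rows for a single day, parsed into dicts, and assumes each artifact falls in exactly one bucket. The function name `totals_by_type`, its output keys, and the sample numbers are hypothetical.

```python
from collections import defaultdict


def totals_by_type(rows: list) -> dict:
    """Hypothetical helper: merge shared and private buckets per MIME type."""
    totals = defaultdict(lambda: {"created": 0, "shared": 0, "published": 0})
    for row in rows:
        entry = totals[row["artifact_type"]]
        # Assumption: buckets do not overlap, so creation counts add up.
        entry["created"] += row["artifacts_created_count"]
        entry["published"] += row["published_artifacts_created_count"]
        if row["is_shared"]:
            entry["shared"] += row["artifacts_created_count"]
        # distinct_user_count is deliberately not summed: one user can
        # create artifacts in several buckets.
    return dict(totals)


# Made-up rows for illustration only.
rows = [
    {"artifact_type": "text/markdown", "is_shared": False,
     "artifacts_created_count": 7, "published_artifacts_created_count": 0,
     "distinct_user_count": 4},
    {"artifact_type": "text/markdown", "is_shared": True,
     "artifacts_created_count": 3, "published_artifacts_created_count": 1,
     "distinct_user_count": 2},
]
print(totals_by_type(rows))
# {'text/markdown': {'created': 10, 'shared': 3, 'published': 1}}
```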

### Beta Analytics Artifact Group By

- `BetaAnalyticsArtifactGroupBy = "product" or "rbac_group_id" or "user_id"`

  A dimension to group artifact activity by.

  - `"product"`

  - `"rbac_group_id"`

  - `"user_id"`

### Beta Analytics Chat Cowork Unified Chat Metrics

- `BetaAnalyticsChatCoworkUnifiedChatMetrics object`

  Chat activity recorded while members had Chat and Cowork unified turned
  on.

  - `connectors_used_count: number`

    Same measure as `chat_metrics.connectors_used_count`, for activity recorded while members had Chat and Cowork unified turned on.

  - `distinct_artifacts_created_count: number`

    Same measure as `chat_metrics.distinct_artifacts_created_count`, for activity recorded while members had Chat and Cowork unified turned on. Exact in date-range mode: a creation belongs to exactly one day, so the per-day counts never overlap and their sum over the window is the exact count of distinct creations in it.

  - `distinct_connectors_used_count: number or null`

    Same measure as `chat_metrics.distinct_connectors_used_count`, for activity recorded while members had Chat and Cowork unified turned on. Approximate (typical error <2%) in date-range mode. Null on aggregated rows where a distinct count cannot be computed.

  - `distinct_conversation_count: number or null`

    Number of distinct chat conversations the user participated in while they had Chat and Cowork unified turned on. A chat can be left out on a day when all its messages count in `sessions.message_count`. Approximate (typical error <2%) in date-range mode. Null on aggregated rows where a distinct count cannot be computed.

  - `distinct_files_uploaded_count: number or null`

    Number of distinct files linked to the user while they had Chat and Cowork unified turned on, such as files they upload and images Claude's tools return while it works. Unlike `chat_metrics.distinct_files_uploaded_count`, it often includes files Claude delivers to them in Chat. Long text pasted into Chat usually counts as one file. Approximate (typical error <2%) in date-range mode. Null on aggregated rows where a distinct count cannot be computed.

  - `distinct_projects_created_count: number`

    Same measure as `chat_metrics.distinct_projects_created_count`, for activity recorded while members had Chat and Cowork unified turned on. Exact in date-range mode: a creation belongs to exactly one day, so the per-day counts never overlap and their sum over the window is the exact count of distinct creations in it.

  - `distinct_projects_used_count: number or null`

    Same measure as `chat_metrics.distinct_projects_used_count`, for activity recorded while members had Chat and Cowork unified turned on. Approximate (typical error <2%) in date-range mode. Null on aggregated rows where a distinct count cannot be computed.

  - `distinct_shared_artifacts_viewed_count: number or null`

    Always null: shared-artifact views are not currently measured.

  - `distinct_skills_used_count: number or null`

    Same measure as `chat_metrics.distinct_skills_used_count`, for activity recorded while members had Chat and Cowork unified turned on. Approximate (typical error <2%) in date-range mode. Null on aggregated rows where a distinct count cannot be computed.

  - `message_count: number`

    Number of chat messages sent while members had Chat and Cowork unified
    turned on. A chat can start counting as a Cowork session, for example when
    Claude runs code or edits a file in it. Later messages in that chat can then
    count in `sessions.message_count` instead of here, so this count is not
    directly comparable with `chat_metrics.message_count`.

  - `shared_conversations_viewed_count: number`

    Same measure as `chat_metrics.shared_conversations_viewed_count`, for activity recorded while members had Chat and Cowork unified turned on.

  - `thinking_message_count: number`

    Number of chat messages that used extended thinking while members had
    Chat and Cowork unified turned on. It leaves out messages that count in
    `sessions.message_count`, and `sessions` has no thinking count.

### Beta Analytics Chat Cowork Unified Metrics

- `BetaAnalyticsChatCoworkUnifiedMetrics object`

  Activity in Chat and Cowork unified for one user on one day: `chat` holds
  chat activity and `sessions` holds Cowork session activity.

  - `chat: BetaAnalyticsChatCoworkUnifiedChatMetrics`

    Chat activity recorded while members had Chat and Cowork unified turned
    on.

    - `connectors_used_count: number`

      Same measure as `chat_metrics.connectors_used_count`, for activity recorded while members had Chat and Cowork unified turned on.

    - `distinct_artifacts_created_count: number`

      Same measure as `chat_metrics.distinct_artifacts_created_count`, for activity recorded while members had Chat and Cowork unified turned on. Exact in date-range mode: a creation belongs to exactly one day, so the per-day counts never overlap and their sum over the window is the exact count of distinct creations in it.

    - `distinct_connectors_used_count: number or null`

      Same measure as `chat_metrics.distinct_connectors_used_count`, for activity recorded while members had Chat and Cowork unified turned on. Approximate (typical error <2%) in date-range mode. Null on aggregated rows where a distinct count cannot be computed.

    - `distinct_conversation_count: number or null`

      Number of distinct chat conversations the user participated in while they had Chat and Cowork unified turned on. A chat can be left out on a day when all its messages count in `sessions.message_count`. Approximate (typical error <2%) in date-range mode. Null on aggregated rows where a distinct count cannot be computed.

    - `distinct_files_uploaded_count: number or null`

      Number of distinct files linked to the user while they had Chat and Cowork unified turned on, such as files they upload and images Claude's tools return while it works. Unlike `chat_metrics.distinct_files_uploaded_count`, it often includes files Claude delivers to them in Chat. Long text pasted into Chat usually counts as one file. Approximate (typical error <2%) in date-range mode. Null on aggregated rows where a distinct count cannot be computed.

    - `distinct_projects_created_count: number`

      Same measure as `chat_metrics.distinct_projects_created_count`, for activity recorded while members had Chat and Cowork unified turned on. Exact in date-range mode: a creation belongs to exactly one day, so the per-day counts never overlap and their sum over the window is the exact count of distinct creations in it.

    - `distinct_projects_used_count: number or null`

      Same measure as `chat_metrics.distinct_projects_used_count`, for activity recorded while members had Chat and Cowork unified turned on. Approximate (typical error <2%) in date-range mode. Null on aggregated rows where a distinct count cannot be computed.

    - `distinct_shared_artifacts_viewed_count: number or null`

      Always null: shared-artifact views are not currently measured.

    - `distinct_skills_used_count: number or null`

      Same measure as `chat_metrics.distinct_skills_used_count`, for activity recorded while members had Chat and Cowork unified turned on. Approximate (typical error <2%) in date-range mode. Null on aggregated rows where a distinct count cannot be computed.

    - `message_count: number`

      Number of chat messages sent while members had Chat and Cowork unified
      turned on. A chat can start counting as a Cowork session, for example when
      Claude runs code or edits a file in it. Later messages in that chat can then
      count in `sessions.message_count` instead of here, so this count is not
      directly comparable with `chat_metrics.message_count`.

    - `shared_conversations_viewed_count: number`

      Same measure as `chat_metrics.shared_conversations_viewed_count`, for activity recorded while members had Chat and Cowork unified turned on.

    - `thinking_message_count: number`

      Number of chat messages that used extended thinking while members had
      Chat and Cowork unified turned on. It leaves out messages that count in
      `sessions.message_count`, and `sessions` has no thinking count.

  - `sessions: BetaAnalyticsChatCoworkUnifiedSessionsMetrics`

    Cowork session activity recorded while members had Chat and Cowork
    unified turned on.

    - `action_count: number`

      Same measure as `cowork_metrics.action_count`, for activity recorded while members had Chat and Cowork unified turned on.

    - `artifacts_created_count: number`

      Same measure as `cowork_metrics.artifacts_created_count`, for activity recorded while members had Chat and Cowork unified turned on. Exact in date-range mode: a creation belongs to exactly one day, so the per-day counts never overlap and their sum over the window is the exact count of distinct creations in it.

    - `connectors_used_count: number`

      Same measure as `cowork_metrics.connectors_used_count`, for activity recorded while members had Chat and Cowork unified turned on.

    - `dispatch_turn_count: number`

      Same measure as `cowork_metrics.dispatch_turn_count`, for activity recorded while members had Chat and Cowork unified turned on.

    - `distinct_connectors_used_count: number or null`

      Same measure as `cowork_metrics.distinct_connectors_used_count`, for activity recorded while members had Chat and Cowork unified turned on. Approximate (typical error <2%) in date-range mode. Null on aggregated rows where a distinct count cannot be computed.

    - `distinct_plugins_used_count: number or null`

      Same measure as `cowork_metrics.distinct_plugins_used_count`, for activity recorded while members had Chat and Cowork unified turned on. Approximate (typical error <2%) in date-range mode. Null on aggregated rows where a distinct count cannot be computed.

    - `distinct_session_count: number or null`

      Same measure as `cowork_metrics.distinct_session_count`, for activity recorded while members had Chat and Cowork unified turned on. Approximate (typical error <2%) in date-range mode. Null on aggregated rows where a distinct count cannot be computed.

    - `distinct_skills_used_count: number or null`

      Same measure as `cowork_metrics.distinct_skills_used_count`, for activity recorded while members had Chat and Cowork unified turned on. Approximate (typical error <2%) in date-range mode. Null on aggregated rows where a distinct count cannot be computed.

    - `edit_tool_count: number or null`

      Same measure as `cowork_metrics.edit_tool_count`, for activity recorded while members had Chat and Cowork unified turned on.

    - `file_edit_count: number or null`

      Same measure as `cowork_metrics.file_edit_count`, for activity recorded while members had Chat and Cowork unified turned on.

    - `message_count: number`

      Same measure as `cowork_metrics.message_count`, for activity recorded while members had Chat and Cowork unified turned on.

    - `multi_edit_tool_count: number or null`

      Same measure as `cowork_metrics.multi_edit_tool_count`, for activity recorded while members had Chat and Cowork unified turned on. Claude no longer has a multi-edit tool, so expect 0 when not null; each edit is now a separate Edit tool call, counted in `edit_tool_count` and `file_edit_count`.

    - `notebook_edit_tool_count: number or null`

      Same measure as `cowork_metrics.notebook_edit_tool_count`, for activity recorded while members had Chat and Cowork unified turned on.

    - `plugins_used_count: number or null`

      Same measure as `cowork_metrics.plugins_used_count`, for activity recorded while members had Chat and Cowork unified turned on.

    - `sessions_with_file_edits_count: number or null`

      Same measure as `cowork_metrics.sessions_with_file_edits_count`, for activity recorded while members had Chat and Cowork unified turned on. Approximate (typical error <2%) in date-range mode. Null on aggregated rows where a distinct count cannot be computed.

    - `skills_used_count: number`

      Same measure as `cowork_metrics.skills_used_count`, for activity recorded while members had Chat and Cowork unified turned on.

    - `write_tool_count: number or null`

      Same measure as `cowork_metrics.write_tool_count`, for activity recorded while members had Chat and Cowork unified turned on.
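
Messages in a unified chat can move from `chat.message_count` to `sessions.message_count`, which affects both totals and ratios. One possible way to handle the split is sketched here, assuming a message counts in only one of the two fields. The function names and sample values are hypothetical.

```python
from typing import Optional


def unified_message_total(metrics: dict) -> int:
    """Hypothetical helper: all messages across the unified surface."""
    # Assumption: a message counts in chat or in sessions, never both.
    return metrics["chat"]["message_count"] + metrics["sessions"]["message_count"]


def chat_thinking_share(metrics: dict) -> Optional[float]:
    """Hypothetical helper: share of chat messages that used extended thinking."""
    chat = metrics["chat"]
    if chat["message_count"] == 0:
        return None  # No chat messages, so the ratio is undefined.
    # The numerator leaves out session messages, so the denominator does too.
    return chat["thinking_message_count"] / chat["message_count"]


# Made-up values; only the fields used above are shown.
unified = {
    "chat": {"message_count": 40, "thinking_message_count": 10},
    "sessions": {"message_count": 25},
}
print(unified_message_total(unified))  # 65
print(chat_thinking_share(unified))    # 0.25
```

Dividing `thinking_message_count` by the combined total would understate the share, because `sessions` has no thinking count to add to the numerator.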

### Beta Analytics Chat Cowork Unified Sessions Metrics

- `BetaAnalyticsChatCoworkUnifiedSessionsMetrics object`

  Cowork session activity recorded while members had Chat and Cowork
  unified turned on.

  - `action_count: number`

    Same measure as `cowork_metrics.action_count`, for activity recorded while members had Chat and Cowork unified turned on.

  - `artifacts_created_count: number`

    Same measure as `cowork_metrics.artifacts_created_count`, for activity recorded while members had Chat and Cowork unified turned on. Exact in date-range mode: a creation belongs to exactly one day, so the per-day counts never overlap and their sum over the window is the exact count of distinct creations in it.

  - `connectors_used_count: number`

    Same measure as `cowork_metrics.connectors_used_count`, for activity recorded while members had Chat and Cowork unified turned on.

  - `dispatch_turn_count: number`

    Same measure as `cowork_metrics.dispatch_turn_count`, for activity recorded while members had Chat and Cowork unified turned on.

  - `distinct_connectors_used_count: number or null`

    Same measure as `cowork_metrics.distinct_connectors_used_count`, for activity recorded while members had Chat and Cowork unified turned on. Approximate (typical error <2%) in date-range mode. Null on aggregated rows where a distinct count cannot be computed.

  - `distinct_plugins_used_count: number or null`

    Same measure as `cowork_metrics.distinct_plugins_used_count`, for activity recorded while members had Chat and Cowork unified turned on. Approximate (typical error <2%) in date-range mode. Null on aggregated rows where a distinct count cannot be computed.

  - `distinct_session_count: number or null`

    Same measure as `cowork_metrics.distinct_session_count`, for activity recorded while members had Chat and Cowork unified turned on. Approximate (typical error <2%) in date-range mode. Null on aggregated rows where a distinct count cannot be computed.

  - `distinct_skills_used_count: number or null`

    Same measure as `cowork_metrics.distinct_skills_used_count`, for activity recorded while members had Chat and Cowork unified turned on. Approximate (typical error <2%) in date-range mode. Null on aggregated rows where a distinct count cannot be computed.

  - `edit_tool_count: number or null`

    Same measure as `cowork_metrics.edit_tool_count`, for activity recorded while members had Chat and Cowork unified turned on.

  - `file_edit_count: number or null`

    Same measure as `cowork_metrics.file_edit_count`, for activity recorded while members had Chat and Cowork unified turned on.

  - `message_count: number`

    Same measure as `cowork_metrics.message_count`, for activity recorded while members had Chat and Cowork unified turned on.

  - `multi_edit_tool_count: number or null`

    Same measure as `cowork_metrics.multi_edit_tool_count`, for activity recorded while members had Chat and Cowork unified turned on. Claude no longer has a multi-edit tool, so expect 0 when not null; each edit is now a separate Edit tool call, counted in `edit_tool_count` and `file_edit_count`.

  - `notebook_edit_tool_count: number or null`

    Same measure as `cowork_metrics.notebook_edit_tool_count`, for activity recorded while members had Chat and Cowork unified turned on.

  - `plugins_used_count: number or null`

    Same measure as `cowork_metrics.plugins_used_count`, for activity recorded while members had Chat and Cowork unified turned on.

  - `sessions_with_file_edits_count: number or null`

    Same measure as `cowork_metrics.sessions_with_file_edits_count`, for activity recorded while members had Chat and Cowork unified turned on. Approximate (typical error <2%) in date-range mode. Null on aggregated rows where a distinct count cannot be computed.

  - `skills_used_count: number`

    Same measure as `cowork_metrics.skills_used_count`, for activity recorded while members had Chat and Cowork unified turned on.

  - `write_tool_count: number or null`

    Same measure as `cowork_metrics.write_tool_count`, for activity recorded while members had Chat and Cowork unified turned on.

### Beta Analytics Chat Metrics

- `BetaAnalyticsChatMetrics object`

  Claude.ai activity metrics for a single user on a given day.

  - `connectors_used_count: number`

    Number of MCP connector invocations.

  - `distinct_artifacts_created_count: number`

    Number of distinct artifacts created. Exact in date-range mode: a creation belongs to exactly one day, so the per-day counts never overlap and their sum over the window is the exact count of distinct creations in it.

  - `distinct_connectors_used_count: number or null`

    Distinct claude.ai connectors this user used. Excludes calls whose connector could not be identified and all calls from organizations with zero data retention. Approximate (typical error <2%) in date-range mode. Null on aggregated rows where a distinct count cannot be computed.

  - `distinct_conversation_count: number or null`

    Number of distinct conversations the user participated in. Approximate (typical error <2%) in date-range mode. Null on aggregated rows where a distinct count cannot be computed.

  - `distinct_files_uploaded_count: number or null`

    Number of distinct files linked to the user. This includes files they upload and images Claude's tools return while it works, but usually not files Claude delivers to them in Chat. An image or PDF uploaded to a chat while code execution and file creation are turned on often counts as two files. Long text pasted into Chat usually counts as one file. Approximate (typical error <2%) in date-range mode. Null on aggregated rows where a distinct count cannot be computed.

  - `distinct_projects_created_count: number`

    Number of distinct projects created. Exact in date-range mode: a creation belongs to exactly one day, so the per-day counts never overlap and their sum over the window is the exact count of distinct creations in it.

  - `distinct_projects_used_count: number or null`

    Number of distinct projects used. Approximate (typical error <2%) in date-range mode. Null on aggregated rows where a distinct count cannot be computed.

  - `distinct_shared_artifacts_viewed_count: number or null`

    Number of distinct shared artifacts the user viewed. Approximate (typical error <2%) in date-range mode. Null on aggregated rows where a distinct count cannot be computed.

  - `distinct_skills_used_count: number or null`

    Number of distinct skills used. Approximate (typical error <2%) in date-range mode. Null on aggregated rows where a distinct count cannot be computed.

  - `message_count: number`

    Number of messages sent.

  - `shared_conversations_viewed_count: number`

    Number of times the user opened a shared conversation in a project.

  - `thinking_message_count: number`

    Number of messages that used extended thinking.
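
The creation counts can be summed across days, but the other distinct counts cannot, because the same conversation, project, or skill may appear on several days. A minimal sketch of that distinction follows, assuming one `BetaAnalyticsChatMetrics` dict per day. The name `sum_creations` and the sample data are hypothetical.

```python
# Each creation belongs to exactly one day, so these sums are exact.
CREATION_FIELDS = (
    "distinct_artifacts_created_count",
    "distinct_projects_created_count",
)


def sum_creations(daily_metrics: list) -> dict:
    """Hypothetical helper: total the creation counts over a window of days."""
    return {
        field: sum(day[field] for day in daily_metrics)
        for field in CREATION_FIELDS
    }


# Made-up conversation IDs: "b" is active on both days.
conversations_by_day = [{"a", "b"}, {"b", "c"}]
summed = sum(len(day) for day in conversations_by_day)
distinct = len(set().union(*conversations_by_day))
print(summed, distinct)  # 4 3
```

The sum counts `"b"` twice. For a window-level value of a field such as `distinct_conversation_count`, date-range mode's approximate figure is likely a better choice than adding per-day values.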

### Beta Analytics Claude Code Metrics

- `BetaAnalyticsClaudeCodeMetrics object`

  Claude Code activity metrics for a single user on a given day.

  - `core_metrics: BetaAnalyticsCoreCodeMetrics`

    Core Claude Code activity metrics for a single user on a given day.

    - `artifacts_created_count: number`

      Number of artifacts created in Claude Code sessions: an artifact counts once, on the day a session first saves it. Counted from 2026-08-17; 0 on earlier days. Exact in date-range mode: a creation belongs to exactly one day, so the per-day counts never overlap and their sum over the window is the exact count of distinct creations in it.

    - `commit_count: number`

      Number of commits made via Claude Code.

    - `distinct_session_count: number or null`

      Number of distinct Claude Code sessions. On aggregated rows and in date-range mode, this is the sum of the per-day distinct counts. A session almost never crosses a UTC day boundary, so in practice the sum is the true distinct count.

    - `lines_of_code: BetaAnalyticsLinesOfCode`

      Lines of code added and removed via Claude Code.

      - `added_count: number`

        Lines of code added.

      - `removed_count: number`

        Lines of code removed.

    - `pull_request_count: number`

      Number of pull requests created via Claude Code.

  - `tool_actions: BetaAnalyticsToolActions`

    Per-tool accepted/rejected counts for Claude Code file modification tools.

    - `edit_tool: BetaAnalyticsToolActionCounts`

      Accepted/rejected counts for a single Claude Code tool type.

      - `accepted_count: number`

        Number of tool proposals accepted.

      - `rejected_count: number`

        Number of tool proposals rejected.

    - `multi_edit_tool: BetaAnalyticsToolActionCounts`

      Accepted/rejected counts for a single Claude Code tool type.

    - `notebook_edit_tool: BetaAnalyticsToolActionCounts`

      Accepted/rejected counts for a single Claude Code tool type.

    - `write_tool: BetaAnalyticsToolActionCounts`

      Accepted/rejected counts for a single Claude Code tool type.
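
The per-tool counts and line counts can be combined into simple derived figures. This sketch assumes a `BetaAnalyticsClaudeCodeMetrics` object parsed into a dict; the acceptance rate and net-lines figures are illustrative calculations rather than API fields, and the function names and sample values are hypothetical.

```python
from typing import Optional

TOOLS = ("edit_tool", "multi_edit_tool", "notebook_edit_tool", "write_tool")


def acceptance_rate(metrics: dict) -> Optional[float]:
    """Hypothetical metric: accepted / (accepted + rejected) across all tools."""
    actions = metrics["tool_actions"]
    accepted = sum(actions[tool]["accepted_count"] for tool in TOOLS)
    rejected = sum(actions[tool]["rejected_count"] for tool in TOOLS)
    proposals = accepted + rejected
    # With no proposals the rate is undefined, not zero.
    return accepted / proposals if proposals else None


def net_lines(metrics: dict) -> int:
    """Hypothetical metric: lines added minus lines removed."""
    lines = metrics["core_metrics"]["lines_of_code"]
    return lines["added_count"] - lines["removed_count"]


# Made-up values; only the fields used above are shown.
code_metrics = {
    "core_metrics": {"lines_of_code": {"added_count": 120, "removed_count": 45}},
    "tool_actions": {
        "edit_tool": {"accepted_count": 8, "rejected_count": 2},
        "multi_edit_tool": {"accepted_count": 0, "rejected_count": 0},
        "notebook_edit_tool": {"accepted_count": 0, "rejected_count": 0},
        "write_tool": {"accepted_count": 1, "rejected_count": 1},
    },
}
print(acceptance_rate(code_metrics))  # 0.75
print(net_lines(code_metrics))        # 75
```

Pooling the raw counts before dividing weights each tool by how often it was used, which averaging per-tool rates would not do.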

### Beta Analytics Claude Tag Category

- `BetaAnalyticsClaudeTagCategory = "dm" or "engaged" or "monitoring" or 2 more`

  - `"dm"`

  - `"engaged"`

  - `"monitoring"`

  - `"proactive"`

  - `"scheduled"`

### Beta Analytics Claude Tag Metrics

- `BetaAnalyticsClaudeTagMetrics object`

  Claude Tag activity metrics for a single linked user on a given day.

  - `active_day_count: number or null`

    1 on a day the user was active in Claude Tag in Slack, otherwise 0. Summed over the window in date-range mode, so it is the number of active days; on grouped rows, the total of each member's active days. Null when Claude Tag data cannot be read for the request. Otherwise, 0 on a row filtered by project, and null on any other row when no covered day was measured.

  - `active_message_count: number or null`

    Number of the user's Slack messages that made them active: @-mentions, direct messages, group direct message asks, and thread posts Claude answered. Other messages are not counted. Null when Claude Tag data cannot be read for the request. Otherwise, 0 on a row filtered by project, and null on any other row when no covered day was measured.
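
Null and 0 mean different things for these two fields, so a derived figure should keep them apart. A minimal sketch, assuming a `BetaAnalyticsClaudeTagMetrics` dict; the messages-per-active-day ratio, the function name, and the sample values are hypothetical.

```python
from typing import Optional


def messages_per_active_day(tag: dict) -> Optional[float]:
    """Hypothetical metric: average active messages per active day."""
    days = tag["active_day_count"]
    messages = tag["active_message_count"]
    if days is None or messages is None:
        return None  # Data unreadable or not measured: do not treat as 0.
    if days == 0:
        return 0.0  # Assumption: report no active days as a rate of 0.
    return messages / days


# Made-up date-range row: 12 active messages over 4 active days.
print(messages_per_active_day({"active_day_count": 4, "active_message_count": 12}))
# 3.0
```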

### Beta Analytics Connector Activity

- `BetaAnalyticsConnectorActivity object`

  Per-connector activity data for a given day.

  - `chat_metrics: BetaAnalyticsConnectorChatMetrics`

    Claude.ai activity metrics for a single connector on a given day.

    - `distinct_conversation_connector_used_count: number or null`

      Number of distinct conversations in which the connector was used. Approximate (typical error <2%) in date-range mode. Null on aggregated rows where a distinct count cannot be computed.

  - `claude_code_metrics: BetaAnalyticsConnectorClaudeCodeMetrics`

    Claude Code activity metrics for a single connector on a given day.

    - `distinct_session_connector_used_count: number or null`

      Number of distinct Claude Code sessions in which the connector was used. Approximate (typical error <2%) in date-range mode. Null on aggregated rows where a distinct count cannot be computed.

  - `connector_display_name: string or null`

    Human-readable display name for rows whose `connector_name` is an opaque connector ID rather than a readable name. It is resolved at request time from the organization's connectors, including connectors that have since been removed.

    `connector_name` remains the row's stable key for sorting and pagination, and `filter[]=connector_name:{value}` also matches these rows by display name. Display names are not unique, and the same connector's claude.ai usage can appear under a separate row with a readable `connector_name`.

    Null when `connector_name` is already a readable name, when the ID cannot be resolved to one of the organization's connectors, or when display-name resolution is not enabled for this organization.

  - `connector_name: string`

    Name of the connector. Some rows carry an opaque connector ID here instead of a readable name; `connector_display_name` holds the resolved name for those rows.

  - `cowork_metrics: BetaAnalyticsConnectorCoworkMetrics`

    Cowork activity metrics for a single connector on a given day.

    - `distinct_session_connector_used_count: number or null`

      Number of distinct Cowork sessions in which the connector was used. Approximate (typical error <2%) in date-range mode. Null on aggregated rows where a distinct count cannot be computed.

  - `distinct_user_count: number`

    Number of distinct users who used the connector on the requested day. In date-range mode, it is recomputed as an exact distinct count over the requested window, never as a sum of per-day values.

  - `individual_auth_distinct_user_count: number or null`

    Number of distinct users whose use of this connector on the requested day ran on their own individual credential, connected through their own consent flow. Companion bucket to `managed_auth_distinct_user_count`, which carries the measurement, attribution, and null rules. Users whose requests used no stored credential count in neither bucket.

  - `managed_auth_distinct_user_count: number or null`

    Number of distinct users whose use of this connector on the requested day ran on Enterprise Managed Auth (an organization-managed credential provisioned through the organization's identity provider), as read from the token record each request used.

    Null, never 0, in any of these cases: managed-auth reporting is not enabled for the organization; the value cannot be attributed to the row; neither credentialed requests nor managed-token mint events were observed that day (a mint event is a managed credential being provisioned for a user's use of the connector); or the day predates 2026-07-01, the first day the backing data exists (the data is forward-only, with no backfill).

    When credentialed requests or mint events were observed and attributed, both this field and `individual_auth_distinct_user_count` are populated, reporting 0 for a bucket with no users. The two counts are independent, not a partition: a user whose requests that day used both kinds of credential counts in both.

    Mint events carry user attribution but not surface attribution. They count as observed auth activity on `user_id` and `rbac_group_id` cuts, attributed to the user the credential was provisioned for, but never on a cut that references `product` (group or filter).

    Date-range rollup mode (`starting_date`/`ending_date`) computes both fields exactly over the window, as distinct users with at least one qualifying day, when the whole window starts on or after 2026-07-01. The null-versus-0 and mint-event rules then apply to the window in place of the day. A range starting earlier reports every managed-auth field as null, never a partial-window value.

  - `office_metrics: BetaAnalyticsConnectorOfficeMetrics`

    Office Agent activity metrics for a single connector on a given day, broken out by Office product.

    - `excel: BetaAnalyticsConnectorOfficeProductMetrics`

      Office Agent activity metrics for a single connector on a given day within one Office product.

      - `distinct_session_connector_used_count: number or null`

        Number of distinct Office Agent sessions in which the connector was used. Approximate (typical error <2%) in date-range mode. Null on aggregated rows where a distinct count cannot be computed.

    - `outlook: BetaAnalyticsConnectorOfficeProductMetrics`

      Office Agent activity metrics for a single connector on a given day within one Office product.

    - `powerpoint: BetaAnalyticsConnectorOfficeProductMetrics`

      Office Agent activity metrics for a single connector on a given day within one Office product.

    - `word: BetaAnalyticsConnectorOfficeProductMetrics`

      Office Agent activity metrics for a single connector on a given day within one Office product.

  - `read_call_count: number or null`

    Number of connector tool calls on the requested day whose trusted read-only annotation marked them read-only. Call count, not distinct users. Every call recorded on a classified surface lands in exactly one of `read_call_count`, `write_call_count`, or `unclassified_call_count`, so the three sum to the day's classified calls.

    Classification is forward-only per surface: claude.ai from 2026-06-01, Claude Code from 2026-05-30, Claude in Office from 2026-05-29, and Cowork from 2026-06-02 (calls from Cowork clients that predate annotation forwarding land in `unclassified_call_count`). Null, never 0, when the value cannot be stated: the read/write split is not enabled for this organization, or the day predates 2026-05-29.

    For a date-range total, sum the per-day values, but treat a window that extends before 2026-05-29 as null rather than summing only its covered days. Date-range rollup mode (`starting_date`/`ending_date`) applies both rules server-side.

  - `unclassified_call_count: number or null`

    Number of connector tool calls on the requested day with no trusted read-only annotation. The annotation is optional in the MCP spec and is discarded when connector access controls are active, so unclassified calls are common. Compared against the other two buckets, this field shows how much of the day's classified activity the read/write split actually covers. Call count, not distinct users. One of the three call-classification buckets; see `read_call_count` for the per-surface data-start dates, null conditions, and date-range guidance.

  - `write_call_count: number or null`

    Number of connector tool calls on the requested day whose trusted read-only annotation marked them not read-only. Call count, not distinct users. One of the three call-classification buckets; see `read_call_count` for the per-surface data-start dates, null conditions, and date-range guidance.

  - `chat_cowork_unified_metrics: optional BetaAnalyticsConnectorChatCoworkUnifiedMetrics or null`

    Connector use recorded while members had Chat and Cowork unified (Cowork's features inside claude.ai chat) turned on, split into chat conversations and Cowork sessions. A count is null in date-range mode where it cannot be computed. Omitted from the response where Chat and Cowork unified is not available.

    - `chat: BetaAnalyticsConnectorChatCoworkUnifiedChatMetrics`

      A connector's use in chat conversations recorded while members had
      Chat and Cowork unified turned on.

      - `distinct_conversation_connector_used_count: number or null`

        Same measure as `chat_metrics.distinct_conversation_connector_used_count`, for activity recorded while members had Chat and Cowork unified turned on. Approximate (typical error <2%) in date-range mode. Null on aggregated rows where a distinct count cannot be computed.

    - `sessions: BetaAnalyticsConnectorChatCoworkUnifiedSessionsMetrics`

      A connector's use in Cowork sessions recorded while members had
      Chat and Cowork unified turned on.

      - `distinct_session_connector_used_count: number or null`

        Same measure as `cowork_metrics.distinct_session_connector_used_count`, for activity recorded while members had Chat and Cowork unified turned on. Approximate (typical error <2%) in date-range mode. Null on aggregated rows where a distinct count cannot be computed.

  - `product: optional string or null`

    Product that produced this row's activity: one of `chat`, `claude_code`, `cowork`, `office_agent`, or `chat_cowork_unified` (Chat and Cowork unified). These are the canonical Cost & Usage product names; an `office_agent` row's per-surface breakdown is in its `office_metrics`. Present only when the request grouped by `product`.

    On `/plugins`, only `cowork`, `claude_code`, and `chat_cowork_unified` occur (the only surfaces with plugin attribution). On `/artifacts`, only `chat`, `claude_code`, `cowork`, and `chat_cowork_unified` occur (the surfaces that create artifacts). `/apps/chat/projects` does not support the product dimension; a `product` entry in `group_by[]` or `filter[]` there is rejected.

  - `rbac_group_id: optional string or null`

    Tagged RBAC group identifier (`rbac_group_...`), matching the spend-limits API spelling. Present only when the request grouped by `rbac_group_id`.

  - `rbac_group_name: optional string or null`

    Resolved RBAC group display name, alongside `rbac_group_id` when name resolution is available. Null if the group has been deleted or its name could not be resolved; `rbac_group_id` remains the stable key.

  - `user_id: optional string or null`

    Tagged user identifier (e.g. `user_...`). Present only when the request grouped by `user_id`.
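
The null and aggregation rules for the call-classification and auth fields can be applied client-side when working from per-day rows. This is a minimal sketch, assuming each row is the decoded JSON object for one connector on one day. The helper names and sample numbers are hypothetical, and treating any single null day as making the whole total null is an assumption.

```python
from datetime import date
from typing import Optional

# First day the read/write split has data (see `read_call_count`).
CLASSIFICATION_START = date(2026, 5, 29)
BUCKETS = ("read_call_count", "write_call_count", "unclassified_call_count")


def range_call_totals(window_start: date, daily_rows: list) -> Optional[dict]:
    """Hypothetical helper: sum the three buckets, or None if not stateable."""
    if window_start < CLASSIFICATION_START:
        return None  # Never report a partial-window sum.
    totals = dict.fromkeys(BUCKETS, 0)
    for row in daily_rows:
        for bucket in BUCKETS:
            if row[bucket] is None:
                return None  # Assumption: one null day makes the total null.
            totals[bucket] += row[bucket]
    return totals


def split_coverage(totals: dict) -> Optional[float]:
    """Hypothetical helper: share of calls the read/write split covers."""
    all_calls = sum(totals[bucket] for bucket in BUCKETS)
    if all_calls == 0:
        return None
    return (totals["read_call_count"] + totals["write_call_count"]) / all_calls


def credentialed_user_bounds(row: dict) -> Optional[tuple]:
    """Hypothetical helper: (lower, upper) bounds on users in either auth bucket."""
    managed = row["managed_auth_distinct_user_count"]
    individual = row["individual_auth_distinct_user_count"]
    if managed is None or individual is None:
        return None
    # The buckets can overlap: full overlap gives the max, none gives the sum.
    return max(managed, individual), managed + individual


# Hypothetical sample rows.
days = [
    {"read_call_count": 6, "write_call_count": 2, "unclassified_call_count": 2},
    {"read_call_count": 4, "write_call_count": 0, "unclassified_call_count": 6},
]
totals = range_call_totals(date(2026, 7, 1), days)
print(split_coverage(totals))  # 0.6
```

Because the two auth counts are not a partition, adding them gives only an upper bound on credentialed users.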

### Beta Analytics Connector Chat Cowork Unified Chat Metrics

- `BetaAnalyticsConnectorChatCoworkUnifiedChatMetrics object`

  A connector's use in chat conversations recorded while members had
  Chat and Cowork unified turned on.

  - `distinct_conversation_connector_used_count: number or null`

    Same measure as `chat_metrics.distinct_conversation_connector_used_count`, for activity recorded while members had Chat and Cowork unified turned on. Approximate (typical error <2%) in date-range mode. Null on aggregated rows where a distinct count cannot be computed.

### Beta Analytics Connector Chat Cowork Unified Metrics

- `BetaAnalyticsConnectorChatCoworkUnifiedMetrics object`

  A connector's use in Chat and Cowork unified on one day: `chat` holds its
  use in chat conversations and `sessions` its use in Cowork sessions.

  - `chat: BetaAnalyticsConnectorChatCoworkUnifiedChatMetrics`

    A connector's use in chat conversations recorded while members had
    Chat and Cowork unified turned on.

    - `distinct_conversation_connector_used_count: number or null`

      Same measure as `chat_metrics.distinct_conversation_connector_used_count`, for activity recorded while members had Chat and Cowork unified turned on. Approximate (typical error <2%) in date-range mode. Null on aggregated rows where a distinct count cannot be computed.

  - `sessions: BetaAnalyticsConnectorChatCoworkUnifiedSessionsMetrics`

    A connector's use in Cowork sessions recorded while members had
    Chat and Cowork unified turned on.

    - `distinct_session_connector_used_count: number or null`

      Same measure as `cowork_metrics.distinct_session_connector_used_count`, for activity recorded while members had Chat and Cowork unified turned on. Approximate (typical error <2%) in date-range mode. Null on aggregated rows where a distinct count cannot be computed.
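
On a connector row, this object appears under `chat_cowork_unified_metrics`, which can be omitted, null, or present with null counts. A minimal sketch of telling those cases apart, assuming the row is decoded JSON; the helper name, the output wording, and the sample values are hypothetical.

```python
from typing import Optional


def _fmt(count: Optional[int]) -> str:
    """Hypothetical helper: render a nullable count without turning null into 0."""
    return "n/a" if count is None else str(count)


def describe_unified(row: dict) -> str:
    """Hypothetical helper: summarize Chat and Cowork unified connector use."""
    if "chat_cowork_unified_metrics" not in row:
        return "not available"  # Field omitted from the response.
    unified = row["chat_cowork_unified_metrics"]
    if unified is None:
        return "no value"
    chat = unified["chat"]["distinct_conversation_connector_used_count"]
    sessions = unified["sessions"]["distinct_session_connector_used_count"]
    # Conversations and sessions are different units, so report them separately.
    return f"{_fmt(chat)} conversations, {_fmt(sessions)} sessions"


# Hypothetical sample row.
sample = {
    "chat_cowork_unified_metrics": {
        "chat": {"distinct_conversation_connector_used_count": 12},
        "sessions": {"distinct_session_connector_used_count": None},
    }
}
print(describe_unified(sample))  # 12 conversations, n/a sessions
```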

### Beta Analytics Connector Chat Cowork Unified Sessions Metrics

- `BetaAnalyticsConnectorChatCoworkUnifiedSessionsMetrics object`

  A connector's use in Cowork sessions recorded while members had
  Chat and Cowork unified turned on.

  - `distinct_session_connector_used_count: number or null`

    Same measure as `cowork_metrics.distinct_session_connector_used_count`, for activity recorded while members had Chat and Cowork unified turned on. Approximate (typical error <2%) in date-range mode. Null on aggregated rows where a distinct count cannot be computed.

### Beta Analytics Connector Chat Metrics

- `BetaAnalyticsConnectorChatMetrics object`

  Claude.ai activity metrics for a single connector on a given day.

  - `distinct_conversation_connector_used_count: number or null`

    Number of distinct conversations in which the connector was used. Approximate (typical error <2%) in date-range mode. Null on aggregated rows where a distinct count cannot be computed.

### Beta Analytics Connector Claude Code Metrics

- `BetaAnalyticsConnectorClaudeCodeMetrics object`

  Claude Code activity metrics for a single connector on a given day.

  - `distinct_session_connector_used_count: number or null`

    Number of distinct Claude Code sessions in which the connector was used. Approximate (typical error <2%) in date-range mode. Null on aggregated rows where a distinct count cannot be computed.

### Beta Analytics Connector Cowork Metrics

- `BetaAnalyticsConnectorCoworkMetrics object`

  Cowork activity metrics for a single connector on a given day.

  - `distinct_session_connector_used_count: number or null`

    Number of distinct Cowork sessions in which the connector was used. Approximate (typical error <2%) in date-range mode. Null on aggregated rows where a distinct count cannot be computed.

### Beta Analytics Connector Group By

- `BetaAnalyticsConnectorGroupBy = "product" or "rbac_group_id" or "user_id"`

  A dimension to group connector activity by.

  - `"product"`

  - `"rbac_group_id"`

  - `"user_id"`
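
Each dimension field is present on a row only when the request grouped by it, so among the rows for a single connector the grouped dimensions form a natural lookup key. A minimal sketch, assuming `group_by[]` is sent as a repeated query parameter; the helper names and sample IDs are hypothetical.

```python
from urllib.parse import urlencode

CONNECTOR_DIMENSIONS = {"product", "rbac_group_id", "user_id"}


def group_by_query(dimensions: list) -> str:
    """Hypothetical helper: encode dimensions as repeated `group_by[]` pairs."""
    unknown = set(dimensions) - CONNECTOR_DIMENSIONS
    if unknown:
        raise ValueError(f"unsupported dimensions: {sorted(unknown)}")
    # Assumption: the parameter is repeated once per dimension.
    return urlencode([("group_by[]", dimension) for dimension in dimensions])


def row_key(row: dict, dimensions: list) -> tuple:
    """Hypothetical helper: key one connector's rows by the dimensions the request grouped by."""
    return tuple(row.get(dimension) for dimension in dimensions)


dimensions = ["product", "rbac_group_id"]
# Hypothetical sample row for one connector; the group's name could not be resolved.
row = {"product": "cowork", "rbac_group_id": "rbac_group_a", "rbac_group_name": None}
print(row_key(row, dimensions))  # ('cowork', 'rbac_group_a')
```

Keying on `rbac_group_id` rather than `rbac_group_name` keeps rows addressable when a group is deleted and its name comes back null.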

### Beta Analytics Connector Office Metrics

- `BetaAnalyticsConnectorOfficeMetrics object`

  Office Agent activity metrics for a single connector on a given day, broken out by Office product.

  - `excel: BetaAnalyticsConnectorOfficeProductMetrics`

    Office Agent activity metrics for a single connector on a given day within one Office product.

    - `distinct_session_connector_used_count: number or null`

      Number of distinct Office Agent sessions in which the connector was used. Approximate (typical error <2%) in date-range mode. Null on aggregated rows where a distinct count cannot be computed.

  - `outlook: BetaAnalyticsConnectorOfficeProductMetrics`

    Office Agent activity metrics for a single connector on a given day within one Office product.

  - `powerpoint: BetaAnalyticsConnectorOfficeProductMetrics`

    Office Agent activity metrics for a single connector on a given day within one Office product.

  - `word: BetaAnalyticsConnectorOfficeProductMetrics`

    Office Agent activity metrics for a single connector on a given day within one Office product.
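
All four products share the `BetaAnalyticsConnectorOfficeProductMetrics` shape, so one loop can flatten them. A minimal sketch, assuming decoded JSON; the helper names and sample counts are hypothetical.

```python
from typing import Optional

OFFICE_PRODUCTS = ("excel", "outlook", "powerpoint", "word")


def sessions_by_product(office_metrics: dict) -> dict:
    """Hypothetical helper: map each Office product to its nullable count."""
    return {
        product: office_metrics[product]["distinct_session_connector_used_count"]
        for product in OFFICE_PRODUCTS
    }


def busiest_product(counts: dict) -> Optional[str]:
    """Hypothetical helper: highest known count, skipping null values."""
    known = {product: n for product, n in counts.items() if n is not None}
    return max(known, key=known.get) if known else None


# Hypothetical sample values.
metrics = {
    product: {"distinct_session_connector_used_count": n}
    for product, n in zip(OFFICE_PRODUCTS, (9, None, 2, 4))
}
print(busiest_product(sessions_by_product(metrics)))  # excel
```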

### Beta Analytics Connector Office Product Metrics

- `BetaAnalyticsConnectorOfficeProductMetrics object`

  Office Agent activity metrics for a single connector on a given day within one Office product.

  - `distinct_session_connector_used_count: number or null`

    Number of distinct Office Agent sessions in which the connector was used. Approximate (typical error <2%) in date-range mode. Null on aggregated rows where a distinct count cannot be computed.

### Beta Analytics Context Window

- `BetaAnalyticsContextWindow = "0-200k" or "200k-1M"`

  - `"0-200k"`

  - `"200k-1M"`

### Beta Analytics Core Code Metrics

- `BetaAnalyticsCoreCodeMetrics object`

  Core Claude Code activity metrics for a single user on a given day.

  - `artifacts_created_count: number`

    Number of artifacts created in Claude Code sessions: an artifact counts once, on the day a session first saves it. Counted from 2026-08-17; 0 on earlier days. Exact in date-range mode: a creation belongs to exactly one day, so the per-day counts never overlap and their sum over the window is the exact count of distinct creations in it.

  - `commit_count: number`

    Number of commits made via Claude Code.

  - `distinct_session_count: number or null`

    Number of distinct Claude Code sessions. On aggregated rows and in date-range mode, this is the sum of the per-day distinct counts. A session almost never spans more than one UTC day, so in practice the sum is the true distinct count.

  - `lines_of_code: BetaAnalyticsLinesOfCode`

    Lines of code added and removed via Claude Code.

    - `added_count: number`

      Lines of code added.

    - `removed_count: number`

      Lines of code removed.

  - `pull_request_count: number`

    Number of pull requests created via Claude Code.
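
These per-day metrics can be rolled up by summation. A minimal sketch for one user, assuming each entry is a decoded `BetaAnalyticsCoreCodeMetrics` object; the helper name, the `net_lines` and `artifacts_fully_covered` outputs, and the sample values are hypothetical, and propagating a null session count is an assumption.

```python
from datetime import date

# Artifacts report 0 before this day because counting had not started.
ARTIFACTS_START = date(2026, 8, 17)


def roll_up(window_start: date, days: list) -> dict:
    """Hypothetical helper: combine per-day Claude Code metrics for one user."""
    sessions = [day["distinct_session_count"] for day in days]
    added = sum(day["lines_of_code"]["added_count"] for day in days)
    removed = sum(day["lines_of_code"]["removed_count"] for day in days)
    return {
        "artifacts_created_count": sum(d["artifacts_created_count"] for d in days),
        # False means some zeros may reflect uncounted days, not inactivity.
        "artifacts_fully_covered": window_start >= ARTIFACTS_START,
        "commit_count": sum(day["commit_count"] for day in days),
        "pull_request_count": sum(day["pull_request_count"] for day in days),
        # Assumption: one null day makes the session total null.
        "distinct_session_count": None if None in sessions else sum(sessions),
        "net_lines": added - removed,
    }


# Hypothetical sample days.
days = [
    {"artifacts_created_count": 1, "commit_count": 3, "pull_request_count": 1,
     "distinct_session_count": 2,
     "lines_of_code": {"added_count": 120, "removed_count": 30}},
    {"artifacts_created_count": 0, "commit_count": 2, "pull_request_count": 0,
     "distinct_session_count": 1,
     "lines_of_code": {"added_count": 40, "removed_count": 10}},
]
summary = roll_up(date(2026, 9, 1), days)
print(summary["net_lines"])  # 120
```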

### Beta Analytics Cost Bucketed Result

- `BetaAnalyticsCostBucketedResult object`

  - `amount: string`

    Amount (post-discount, pre-credit) in fractional cents.

  - `claude_tag_category: BetaAnalyticsClaudeTagCategory or null`

    Claude Tag (Claude in Slack) spend category: `engaged` (a person addressed Claude in a channel or thread), `proactive` (Claude responded without being addressed), `scheduled` (a scheduled routine ran), `monitoring` (Claude watched a channel it was asked to monitor), or `dm` (direct messages with Claude). Populated only when `claude_tag_category` is in `group_by[]`; null for usage that is not Claude Tag. New categories may be added over time.

    - `"dm"`

    - `"engaged"`

    - `"monitoring"`

    - `"proactive"`

    - `"scheduled"`

  - `claude_tag_user_id: string or null`

    Slack user ID (for example, `U0123ABCDEF`) of the member the Claude Tag (Claude in Slack) usage is attributed to; this is not a claude.ai user ID. Populated only when `claude_tag_user_id` is in `group_by[]`. Null for usage that is not Claude Tag and for Claude Tag usage that is not attributed to a single user (for example, `monitoring` usage and `proactive` usage that Claude initiated), so per-user rows can sum to less than the Claude Tag total. Cannot be combined with `group_by[]=rbac_group_id` or the `rbac_group_ids[]` filter.

  - `context_window: BetaAnalyticsContextWindow or null`

    Context-window pricing tier of the usage or cost. Null unless `context_window` is in `group_by[]`; it can also be null on grouped rows with no context-window tier, such as code execution.

    - `"0-200k"`

    - `"200k-1M"`

  - `cost_type: BetaAnalyticsCostType or null`

    Cost component when `group_by[]=cost_type`; null otherwise, in which case `amount` is the combined total.

    - `"code_execution"`

    - `"tokens"`

    - `"web_search"`

  - `currency: string`

    Currency code for the cost amount. Currently always `"USD"`.

    default: USD

  - `inference_geo: "global" or "us" or null`

    Inference region of the usage or cost. Null unless `inference_geo` is in `group_by[]`; it can also be null on grouped rows where the region is not set (the rows that `inference_geos[]=not_available` matches).

    - `"global"`

    - `"us"`

  - `list_amount: string`

    List-price amount (pre-discount) in fractional cents.

  - `model: string or null`

    Model that produced the usage or cost, as a model name in the form the `models[]` filter accepts (for example, `claude-opus-5-5`). Null unless `model` is in `group_by[]`; it can also be null on grouped rows whose usage or cost is not attributed to a specific model, such as code execution or some flat fees.

  - `product: string or null`

    Product surface that produced the usage or cost. Null unless `product` is in `group_by[]`; it can also be null on grouped rows whose usage cannot be attributed to a known surface. Values include `chat`, `claude_code`, `cowork`, `office_agent`, `claude_in_chrome`, `claude_design`, `claude-tag`, `chat_cowork_unified`, `claude_meetings`, `science`, and `cc_security_autopatch`. Some unattributed usage is reported as `other`.

    `claude-tag` is Claude Tag, the Claude product in Slack.

    `chat_cowork_unified` is Chat and Cowork unified (Cowork's features inside claude.ai chat): chat and Cowork usage by a member who has it turned on is reported under this value instead of `chat` or `cowork`. It is accepted as a filter only where Chat and Cowork unified is available.

    `claude_meetings` is work that Claude Meetings runs for the organization rather than for a user account. Some of that work is reported under `claude_code` instead, including work from before the organization's reports began to show `claude_meetings`. Other Claude Meetings usage, such as Claude using a member's connectors in a meeting, is reported as the member's own usage and not under `claude_meetings`.

    `science` is Claude Science. Use of the Claude Science plugin in chat and Cowork can be reported under `chat`, `cowork`, or `chat_cowork_unified` instead.

    `cc_security_autopatch` is work that Claude Security runs for the organization.

  - `rbac_group_id: string or null`

    RBAC group (team) the usage is attributed to, in the public tagged `rbac_group_...` spelling. The activity resources use the same spelling for this key, so a team has one ID across resources, and the ID round-trips as an `rbac_group_ids[]` filter value. Populated only when `rbac_group_id` is in `group_by[]`. Attribution uses any-membership semantics: a user in several groups contributes their full usage to each of those groups' rows, so the named-group rows overlap and their sum can exceed the organization total. On grouped rows, a null value marks the single unassigned row: users in no group on that (UTC) day. For the true organization total, run the same query without `group_by[]`.

  - `requests: number or null`

    Number of API requests in this row's scope. Null when `group_by[]` includes `cost_type` or `token_type` (the count has no per-component attribution; read it from the ungrouped response). For sandbox (code-execution) events, this counts execution spans rather than HTTP requests, and these rows have `product: null`.

  - `slack_channel_id: string or null`

    Slack channel the usage originated from. Populated only when `slack_channel_id` is in `group_by[]`; null for usage outside Slack, for some Claude Tag usage that has no channel recorded, and for usage recorded before channel attribution was enabled.

  - `speed: "fast" or "standard" or null`

    Inference speed mode of the usage or cost: `fast` or `standard`. Null unless `speed` is in `group_by[]`.

    - `"fast"`

    - `"standard"`

  - `token_type: BetaAnalyticsTokenType or null`

    Token type when `group_by[]=token_type` and `cost_type=tokens`; null otherwise.

    - `"cache_creation.ephemeral_1h_input_tokens"`

    - `"cache_creation.ephemeral_5m_input_tokens"`

    - `"cache_read_input_tokens"`

    - `"output_tokens"`

    - `"uncached_input_tokens"`
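
`amount` and `list_amount` are strings in fractional cents, and RBAC-grouped rows overlap. A minimal sketch of both points, assuming the amounts are plain decimal strings; the helper names, user and group IDs, and sample amounts are hypothetical, and the grouping function only simulates the any-membership rule described above.

```python
from collections import defaultdict
from decimal import Decimal


def cents_to_dollars(amount: str) -> Decimal:
    """Hypothetical helper. Assumption: `amount` is a decimal string of cents."""
    return Decimal(amount) / 100  # Decimal avoids binary floating-point drift.


def discount_dollars(row: dict) -> Decimal:
    """Hypothetical helper: list price minus the post-discount amount."""
    return cents_to_dollars(row["list_amount"]) - cents_to_dollars(row["amount"])


def any_membership_rows(usage: dict, memberships: dict) -> dict:
    """Simulate RBAC grouping: full usage is added to every group of a user."""
    rows = defaultdict(Decimal)
    for user, cents in usage.items():
        # Users in no group fall into the single unassigned (None) row.
        for group in memberships.get(user) or [None]:
            rows[group] += cents
    return dict(rows)


# Hypothetical sample data.
print(discount_dollars({"list_amount": "15000", "amount": "12345.678"}))  # 26.54322

usage = {"user_a": Decimal(100), "user_b": Decimal(50), "user_c": Decimal(25)}
memberships = {"user_a": ["rbac_group_x", "rbac_group_y"], "user_b": ["rbac_group_x"]}
grouped = any_membership_rows(usage, memberships)
print(sum(grouped.values()), sum(usage.values()))  # 275 175
```

The grouped rows sum to more than the true total because `user_a` is counted in two groups, which is why the total should come from an ungrouped query.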

### Beta Analytics Cost Report Time Bucket

- `BetaAnalyticsCostReportTimeBucket object`

  - `ending_at: string`

    End of the time bucket (exclusive) in RFC 3339 format.

    format: date-time

  - `results: array of BetaAnalyticsCostBucketedResult`

    Rows for this time bucket. Empty when the bucket has no data; otherwise a single combined row when `group_by[]` is omitted, or one row per group (subject to the per-bucket group cap described on the `group_by[]` parameter).

    - `amount: string`

      Amount (post-discount, pre-credit) in fractional cents.

    - `claude_tag_category: BetaAnalyticsClaudeTagCategory or null`

      Claude Tag (Claude in Slack) spend category: `engaged` (a person addressed Claude in a channel or thread), `proactive` (Claude responded without being addressed), `scheduled` (a scheduled routine ran), `monitoring` (Claude watched a channel it was asked to monitor), or `dm` (direct messages with Claude). Populated only when `claude_tag_category` is in `group_by[]`; null for usage that is not Claude Tag. New categories may be added over time.

      - `"dm"`

      - `"engaged"`

      - `"monitoring"`

      - `"proactive"`

      - `"scheduled"`

    - `claude_tag_user_id: string or null`

      Slack user ID (for example, `U0123ABCDEF`) of the member the Claude Tag (Claude in Slack) usage is attributed to; this is not a claude.ai user ID. Populated only when `claude_tag_user_id` is in `group_by[]`. Null for usage that is not Claude Tag and for Claude Tag usage that is not attributed to a single user (for example, `monitoring` usage and `proactive` usage that Claude initiated), so per-user rows can sum to less than the Claude Tag total. Cannot be combined with `group_by[]=rbac_group_id` or the `rbac_group_ids[]` filter.

    - `context_window: BetaAnalyticsContextWindow or null`

      Context-window pricing tier of the usage or cost. Null unless `context_window` is in `group_by[]`; it can also be null on grouped rows with no context-window tier, such as code execution.

      - `"0-200k"`

      - `"200k-1M"`

    - `cost_type: BetaAnalyticsCostType or null`

      Cost component when `group_by[]=cost_type`; null otherwise, in which case `amount` is the combined total.

      - `"code_execution"`

      - `"tokens"`

      - `"web_search"`

    - `currency: string`

      Currency code for the cost amount. Currently always `"USD"`.

      default: USD

    - `inference_geo: "global" or "us" or null`

      Inference region of the usage or cost. Null unless `inference_geo` is in `group_by[]`; it can also be null on grouped rows where the region is not set (the rows that `inference_geos[]=not_available` matches).

      - `"global"`

      - `"us"`

    - `list_amount: string`

      List-price amount (pre-discount) in fractional cents.

    - `model: string or null`

      Model that produced the usage or cost, as a model name in the form the `models[]` filter accepts (for example, `claude-opus-5-5`). Null unless `model` is in `group_by[]`; it can also be null on grouped rows whose usage or cost is not attributed to a specific model, such as code execution or some flat fees.

    - `product: string or null`

      Product surface that produced the usage or cost. Null unless `product` is in `group_by[]`; it can also be null on grouped rows whose usage cannot be attributed to a known surface. Values include `chat`, `claude_code`, `cowork`, `office_agent`, `claude_in_chrome`, `claude_design`, `claude-tag`, `chat_cowork_unified`, `claude_meetings`, `science`, and `cc_security_autopatch`. Some unattributed usage is reported as `other`.

      `claude-tag` is Claude Tag, the Claude product in Slack.

      `chat_cowork_unified` is Chat and Cowork unified (Cowork's features inside claude.ai chat): chat and Cowork usage by a member who has it turned on is reported under this value instead of `chat` or `cowork`. It is accepted as a filter only where Chat and Cowork unified is available.

      `claude_meetings` is work that Claude Meetings runs for the organization rather than for a user account. Some of that work is reported under `claude_code` instead, including work from before the organization's reports began to show `claude_meetings`. Other Claude Meetings usage, such as Claude using a member's connectors in a meeting, is reported as the member's own usage and not under `claude_meetings`.

      `science` is Claude Science. Use of the Claude Science plugin in chat and Cowork can be reported under `chat`, `cowork`, or `chat_cowork_unified` instead.

      `cc_security_autopatch` is work that Claude Security runs for the organization.

    - `rbac_group_id: string or null`

      RBAC group (team) the usage is attributed to, in the public tagged `rbac_group_...` spelling. The activity resources use the same spelling for this key, so a team has one ID across resources, and the ID round-trips as an `rbac_group_ids[]` filter value. Populated only when `rbac_group_id` is in `group_by[]`. Attribution uses any-membership semantics: a user in several groups contributes their full usage to each of those groups' rows, so the named-group rows overlap and their sum can exceed the organization total. On grouped rows, a null value marks the single unassigned row: users in no group on that (UTC) day. For the true organization total, run the same query without `group_by[]`.

    - `requests: number or null`

      Number of API requests in this row's scope. Null when `group_by[]` includes `cost_type` or `token_type` (the count has no per-component attribution; read it from the ungrouped response). For sandbox (code-execution) events, this counts execution spans rather than HTTP requests, and these rows have `product: null`.

    - `slack_channel_id: string or null`

      Slack channel the usage originated from. Populated only when `slack_channel_id` is in `group_by[]`; null for usage outside Slack, for some Claude Tag usage that has no channel recorded, and for usage recorded before channel attribution was enabled.

    - `speed: "fast" or "standard" or null`

      Inference speed mode of the usage or cost: `fast` or `standard`. Null unless `speed` is in `group_by[]`.

      - `"fast"`

      - `"standard"`

    - `token_type: BetaAnalyticsTokenType or null`

      Token type when `group_by[]=token_type` and `cost_type=tokens`; null otherwise.

      - `"cache_creation.ephemeral_1h_input_tokens"`

      - `"cache_creation.ephemeral_5m_input_tokens"`

      - `"cache_read_input_tokens"`

      - `"output_tokens"`

      - `"uncached_input_tokens"`

  - `starting_at: string`

    Start of the time bucket (inclusive) in RFC 3339 format.

    format: date-time
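
Each bucket covers the half-open interval from `starting_at` (inclusive) to `ending_at` (exclusive), so an instant on a boundary belongs to the later bucket. A minimal sketch, assuming decoded JSON with `Z`-suffixed timestamps and decimal-string amounts; the helper names and sample buckets are hypothetical.

```python
from datetime import datetime
from decimal import Decimal
from typing import Optional


def parse_ts(value: str) -> datetime:
    """Hypothetical helper: parse RFC 3339, rewriting `Z` for older Pythons."""
    return datetime.fromisoformat(value.replace("Z", "+00:00"))


def bucket_for(buckets: list, instant: datetime) -> Optional[dict]:
    """Hypothetical helper: find the bucket where start <= instant < end."""
    for bucket in buckets:
        if parse_ts(bucket["starting_at"]) <= instant < parse_ts(bucket["ending_at"]):
            return bucket
    return None


def bucket_total_cents(bucket: dict) -> Decimal:
    """Hypothetical helper: sum row amounts; an empty bucket totals 0."""
    return sum((Decimal(row["amount"]) for row in bucket["results"]), Decimal(0))


# Hypothetical sample buckets.
buckets = [
    {"starting_at": "2026-07-01T00:00:00Z", "ending_at": "2026-07-02T00:00:00Z",
     "results": [{"amount": "10.5"}, {"amount": "4.25"}]},
    {"starting_at": "2026-07-02T00:00:00Z", "ending_at": "2026-07-03T00:00:00Z",
     "results": []},
]
print(bucket_total_cents(buckets[0]))  # 14.75
```

Summing grouped rows may not match the ungrouped total when rows overlap (as with `rbac_group_id`) or when the per-bucket group cap applies.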

### Beta Analytics Cost Type

- `BetaAnalyticsCostType = "code_execution" or "tokens" or "web_search"`

  - `"code_execution"`

  - `"tokens"`

  - `"web_search"`

### Beta Analytics Cost Users Item

- `BetaAnalyticsCostUsersItem object`

  - `actor: BetaAnalyticsUserActor`

    The user this row's usage or cost is attributed to. Always a `user_actor`.

    - `BetaAnalyticsUserActor object`

      - `type: "user_actor"`

        Actor type. Always `"user_actor"`.

      - `deleted: boolean`

        True when the account has been deleted, or when the user is no longer a member of the organization or its associated organizations (for example, their membership was removed or they were deprovisioned via your identity provider). `email_address` and `name` follow the rules described on those fields. The `user_id` is still populated for reconciliation.

      - `email_address: string or null`

        The user's email address, including for most users who are no longer members of the organization or its associated organizations. Null when the account has been deleted and for system-minted service accounts, which have no person's mailbox behind them (check `name`). Can also be withheld (null) for a user who is no longer a member.

      - `name: string or null`

        The user's full name. Null when the user has not set a name. Returns `"Deleted User"` when the account itself has been deleted, or when the user is no longer a member of the organization or its associated organizations and the organization has chosen to hide the names of removed users. Otherwise, the name stays populated for removed users unless `email_address` is withheld, in which case the name is also null. Rows for system-minted service accounts show the service name (for example, `"Claude Security"`) or null.

      - `user_id: string`

        Tagged user ID.

  - `amount: string`

    Amount (post-discount, pre-credit) in fractional cents (minor units).

  - `claude_tag_category: BetaAnalyticsClaudeTagCategory or null`

    Claude Tag (Claude in Slack) spend category: `engaged` (a person addressed Claude in a channel or thread), `proactive` (Claude responded without being addressed), `scheduled` (a scheduled routine ran), `monitoring` (Claude watched a channel it was asked to monitor), or `dm` (direct messages with Claude). Populated only when `claude_tag_category` is in `group_by[]`; null for usage that is not Claude Tag. New categories may be added over time.

    - `"dm"`

    - `"engaged"`

    - `"monitoring"`

    - `"proactive"`

    - `"scheduled"`

  - `claude_tag_user_id: string or null`

    Slack user ID (for example, `U0123ABCDEF`) of the member the Claude Tag (Claude in Slack) usage is attributed to; this is not a claude.ai user ID. Populated only when `claude_tag_user_id` is in `group_by[]`. Null for usage that is not Claude Tag and for Claude Tag usage that is not attributed to a single user (for example, `monitoring` usage and `proactive` usage that Claude initiated), so per-user rows can sum to less than the Claude Tag total. Cannot be combined with `group_by[]=rbac_group_id` or the `rbac_group_ids[]` filter.

  - `context_window: BetaAnalyticsContextWindow or null`

    Context-window pricing tier of the usage or cost. Null unless `context_window` is in `group_by[]`; it can also be null on grouped rows with no context-window tier, such as code execution.

    - `"0-200k"`

    - `"200k-1M"`

  - `cost_type: BetaAnalyticsCostType or null`

    Cost component this row represents; null when `amount` is the combined total.

    - `"code_execution"`

    - `"tokens"`

    - `"web_search"`

  - `currency: string`

    Currency code for the cost amount. Currently always `"USD"`.

    default: USD

  - `ending_at: string or null`

    End of the row's UTC time bucket (exclusive), as an RFC 3339 timestamp; equal to `starting_at` plus one `bucket_width`. Null unless `bucket_width` is set.

    format: date-time

  - `inference_geo: "global" or "us" or null`

    Inference region of the usage or cost. Null unless `inference_geo` is in `group_by[]`; it can also be null on grouped rows where the region is not set (the rows that `inference_geos[]=not_available` matches).

    - `"global"`

    - `"us"`

  - `list_amount: string`

    List-price amount (pre-discount) in fractional cents.

  - `model: string or null`

    Model that produced the usage or cost, as a model name in the form the `models[]` filter accepts (for example, `claude-opus-5-5`). Null unless `model` is in `group_by[]`; it can also be null on grouped rows whose usage or cost is not attributed to a specific model, such as code execution or some flat fees.

  - `product: string or null`

    Product surface that produced the usage or cost. Null unless `product` is in `group_by[]`; it can also be null on grouped rows whose usage cannot be attributed to a known surface. Values include `chat`, `claude_code`, `cowork`, `office_agent`, `claude_in_chrome`, `claude_design`, `claude-tag`, `chat_cowork_unified`, `claude_meetings`, `science`, and `cc_security_autopatch`. Some unattributed usage is reported as `other`.

    `claude-tag` is Claude Tag, the Claude product in Slack.

    `chat_cowork_unified` is Chat and Cowork unified (Cowork's features inside claude.ai chat): chat and Cowork usage by a member who has it turned on is reported under this value instead of `chat` or `cowork`. It is accepted as a filter only where Chat and Cowork unified is available.

    `claude_meetings` is work that Claude Meetings runs for the organization rather than for a user account. Some of that work is reported under `claude_code` instead, including work from before the organization's reports began to show `claude_meetings`. Other Claude Meetings usage, such as Claude using a member's connectors in a meeting, is reported as the member's own usage and not under `claude_meetings`.

    `science` is Claude Science. Use of the Claude Science plugin in chat and Cowork can be reported under `chat`, `cowork`, or `chat_cowork_unified` instead.

    `cc_security_autopatch` is work that Claude Security runs for the organization.

  - `rbac_group_id: string or null`

    RBAC group (team) the usage is attributed to, in the public tagged `rbac_group_...` spelling. The activity resources use the same spelling for this key, so a team has one ID across resources, and the ID round-trips as an `rbac_group_ids[]` filter value. Populated only when `rbac_group_id` is in `group_by[]`. Attribution uses any-membership semantics: a user in several groups contributes their full usage to each of those groups' rows, so the named-group rows overlap and their sum can exceed the organization total. On grouped rows, a null value marks the single unassigned row: users in no group on that (UTC) day. For the true organization total, run the same query without `group_by[]`.

  - `requests: number or null`

    Number of API requests in this row's scope. Null when `group_by[]` includes `cost_type` or `token_type` (the count has no per-component attribution; read it from the ungrouped response). For sandbox (code-execution) events, this counts execution spans rather than HTTP requests, and these rows have `product: null`.

  - `slack_channel_id: string or null`

    Slack channel the usage originated from. Populated only when `slack_channel_id` is in `group_by[]`; null for usage outside Slack, for some Claude Tag usage that has no channel recorded, and for usage recorded before channel attribution was enabled.

  - `speed: "fast" or "standard" or null`

    Inference speed mode of the usage or cost: `fast` or `standard`. Null unless `speed` is in `group_by[]`.

    - `"fast"`

    - `"standard"`

  - `starting_at: string or null`

    Start of the row's UTC time bucket (inclusive), as an RFC 3339 timestamp. Null unless `bucket_width` is set. Without `bucket_width`, each row aggregates the whole requested range, with the requested `starting_at` and `ending_at` each rounded down to the hour.

    format: date-time

  - `token_type: BetaAnalyticsTokenType or null`

    Token type when `cost_type` is `tokens`; null otherwise.

    - `"cache_creation.ephemeral_1h_input_tokens"`

    - `"cache_creation.ephemeral_5m_input_tokens"`

    - `"cache_read_input_tokens"`

    - `"output_tokens"`

    - `"uncached_input_tokens"`
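
The any-membership rule for `rbac_group_id` can be sketched as follows, showing why summing grouped rows overstates the organization total. The users, group IDs, amounts, and the `rows_by_group` helper are hypothetical; this is a minimal model of the rule, not the server's implementation.

```python
from collections import defaultdict

# Hypothetical usage amounts and group memberships for one UTC day.
usage_by_user = {"user_a": 100, "user_b": 40, "user_c": 10}
groups_by_user = {
    "user_a": ["rbac_group_x", "rbac_group_y"],
    "user_b": ["rbac_group_x"],
    "user_c": [],
}


def rows_by_group(usage, groups):
    """Hypothetical helper: build one row per group under any-membership."""
    rows = defaultdict(int)
    for user, amount in usage.items():
        # Full usage goes to every group; users in no group go to the None row.
        for group in groups.get(user) or [None]:
            rows[group] += amount
    return dict(rows)


rows = rows_by_group(usage_by_user, groups_by_user)
grouped_sum = sum(rows.values())  # 250: user_a is counted twice
org_total = sum(usage_by_user.values())  # 150
```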

### Beta Analytics Cowork Metrics

- `BetaAnalyticsCoworkMetrics object`

  Cowork activity metrics for a single user on a given day.

  - `action_count: number`

    Number of tool actions completed in Cowork sessions

  - `artifacts_created_count: number`

    Number of artifacts created in Cowork sessions: an artifact counts once, on the day a session first saves it. Counted from 2026-08-17; 0 on earlier days. Exact in date-range mode: a creation belongs to exactly one day, so the per-day counts never overlap and their sum over the window is the exact count of distinct creations in it.

  - `connectors_used_count: number`

    Total number of connector invocations in Cowork sessions

  - `dispatch_turn_count: number`

    Number of Dispatch (background agent) turns completed

  - `distinct_connectors_used_count: number or null`

    Number of distinct connectors used in Cowork sessions. Approximate (typical error <2%) in date-range mode. Null on aggregated rows where a distinct count cannot be computed.

  - `distinct_plugins_used_count: number or null`

    Number of distinct plugins used in Cowork sessions. Null while Cowork plugin-use metrics are not enabled for this organization. Approximate (typical error <2%) in date-range mode. Null on aggregated rows where a distinct count cannot be computed.

  - `distinct_session_count: number or null`

    Number of distinct Cowork sessions. Approximate (typical error <2%) in date-range mode. Null on aggregated rows where a distinct count cannot be computed.

  - `distinct_skills_used_count: number or null`

    Number of distinct skills used in Cowork sessions. Approximate (typical error <2%) in date-range mode. Null on aggregated rows where a distinct count cannot be computed.

  - `edit_tool_count: number or null`

    Number of successful Edit tool calls in Cowork sessions. Null while the file-edit metrics are not enabled for this organization.

  - `file_edit_count: number or null`

    Number of successful file-edit tool calls (Edit, MultiEdit, Write, NotebookEdit) in Cowork sessions. Null, never 0, while the file-edit metrics are not enabled for this organization.

  - `message_count: number`

    Number of messages sent in Cowork sessions

  - `multi_edit_tool_count: number or null`

    Number of successful MultiEdit tool calls in Cowork sessions. Null while the file-edit metrics are not enabled for this organization.

  - `notebook_edit_tool_count: number or null`

    Number of successful NotebookEdit tool calls in Cowork sessions. Null while the file-edit metrics are not enabled for this organization.

  - `plugins_used_count: number or null`

    Total number of plugin invocations in Cowork sessions. Null while Cowork plugin-use metrics are not enabled for this organization.

  - `sessions_with_file_edits_count: number or null`

    Number of distinct Cowork sessions with at least one successful file-edit tool call. Null while the file-edit metrics are not enabled for this organization. Approximate (typical error <2%) in date-range mode. Null on aggregated rows where a distinct count cannot be computed.

  - `skills_used_count: number`

    Total number of skill invocations in Cowork sessions

  - `write_tool_count: number or null`

    Number of successful Write tool calls in Cowork sessions. Null while the file-edit metrics are not enabled for this organization.
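
Because `file_edit_count` is null rather than 0 while file-edit metrics are not enabled, a client summing daily rows may want to keep "unknown" distinct from "none". A minimal sketch, assuming daily call counts can be added together; the `sum_nullable` helper, the sample rows, and the choice to return null when any day is null are illustrative assumptions.

```python
from typing import Optional


def sum_nullable(values: list[Optional[int]]) -> Optional[int]:
    """Hypothetical helper: sum counts, or return None if any count is unknown."""
    if any(value is None for value in values):
        return None
    return sum(values)


# Hypothetical daily Cowork rows (other fields omitted).
enabled_days = [{"file_edit_count": 3}, {"file_edit_count": 0}]
disabled_days = [{"file_edit_count": None}, {"file_edit_count": 4}]

known_total = sum_nullable([d["file_edit_count"] for d in enabled_days])  # 3
unknown_total = sum_nullable([d["file_edit_count"] for d in disabled_days])  # None
```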

### Beta Analytics Design Metrics

- `BetaAnalyticsDesignMetrics object`

  Claude Design activity metrics for a single user on a given day.

  - `distinct_projects_created_count: number`

    Number of distinct Claude Design projects created. Exact in date-range mode: a creation belongs to exactly one day, so the per-day counts never overlap and their sum over the window is the exact count of distinct creations in it.

  - `distinct_projects_used_count: number or null`

    Number of distinct Claude Design projects the user worked in. Approximate (typical error <2%) in date-range mode. Null on aggregated rows where a distinct count cannot be computed.

  - `distinct_session_count: number or null`

    Number of distinct Claude Design sessions. Approximate (typical error <2%) in date-range mode. Null on aggregated rows where a distinct count cannot be computed.

  - `message_count: number`

    Number of messages sent in Claude Design sessions
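
The difference between `distinct_projects_created_count` and `distinct_projects_used_count` comes down to whether daily sets overlap. The sketch below uses hypothetical project IDs over two days to show why creations can be summed across days while usage cannot.

```python
# Hypothetical project IDs per day. A project is created on exactly one day,
# but it can be used on many days.
created_by_day = [{"p1"}, {"p2"}]
used_by_day = [{"p1"}, {"p1", "p2"}]

# Creation sets are disjoint, so the sum equals the size of the union.
summed_created = sum(len(day) for day in created_by_day)  # 2
exact_created = len(set().union(*created_by_day))  # 2

# Usage sets overlap on "p1", so the sum overcounts.
summed_used = sum(len(day) for day in used_by_day)  # 3
exact_used = len(set().union(*used_by_day))  # 2
```

For a window-level count of projects used, a date-range request is likely the better source than adding single-day values.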

### Beta Analytics Federated Actor

- `BetaAnalyticsFederatedActor object`

  - `type: "federated_actor"`

  - `provider: BetaAnalyticsFederatedActorProvider`

    The trusted provider that asserted the caller's identity.

    - `BetaAnalyticsFederatedActorAWSProvider object`

      - `type: "aws"`

      - `account_id: string`

        The AWS account the organization is bound to.

      - `signed_principal: string`

        The AWS-signed ARN of the IAM principal that made the requests.

    - `BetaAnalyticsFederatedActorAzureProvider object`

      - `type: "azure"`

      - `subscription_id: string`

        The Azure subscription the organization is bound to.

    - `BetaAnalyticsFederatedActorGCPProvider object`

      - `type: "gcp"`

      - `project_number: string`

        The Google Cloud project the organization is bound to.

    - `BetaAnalyticsFederatedActorOIDCProvider object`

      - `type: "oidc"`

      - `issuer: string or null`

        The federation issuer's URL.

  - `subject: string or null`

    The provider's identifier for the caller: on `aws`, the IAM principal ARN (one role is one actor across its sessions); on `gcp`, the caller's IAM principal identifier as Google Cloud reports it, such as `serviceAccount:<email>`, `user:<email>`, or a `principal://...` URI.
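
A client that reports on `gcp` callers might split `subject` by principal kind. A minimal sketch, assuming only the three forms listed above need special handling; the `split_gcp_subject` helper, its `"principal"` and `"unknown"` labels, and the sample address are hypothetical.

```python
from typing import Optional


def split_gcp_subject(subject: Optional[str]) -> tuple[str, Optional[str]]:
    """Hypothetical helper: return (kind, identifier) for a gcp subject."""
    if subject is None:
        return ("unknown", None)
    if subject.startswith("principal://"):
        return ("principal", subject)  # keep the URI intact
    kind, separator, rest = subject.partition(":")
    if separator and kind in ("serviceAccount", "user"):
        return (kind, rest)
    # The documented forms are examples, so other shapes are passed through.
    return ("unknown", subject)


parsed = split_gcp_subject("user:dev@example.com")  # ("user", "dev@example.com")
```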

### Beta Analytics Federated Actor AWS Provider

- `BetaAnalyticsFederatedActorAWSProvider object`

  - `type: "aws"`

  - `account_id: string`

    The AWS account the organization is bound to.

  - `signed_principal: string`

    The AWS-signed ARN of the IAM principal that made the requests.

### Beta Analytics Federated Actor Azure Provider

- `BetaAnalyticsFederatedActorAzureProvider object`

  - `type: "azure"`

  - `subscription_id: string`

    The Azure subscription the organization is bound to.

### Beta Analytics Federated Actor GCP Provider

- `BetaAnalyticsFederatedActorGCPProvider object`

  - `type: "gcp"`

  - `project_number: string`

    The Google Cloud project the organization is bound to.

### Beta Analytics Federated Actor OIDC Provider

- `BetaAnalyticsFederatedActorOIDCProvider object`

  - `type: "oidc"`

  - `issuer: string or null`

    The federation issuer's URL.

### Beta Analytics Federated Actor Provider

- `BetaAnalyticsFederatedActorProvider = BetaAnalyticsFederatedActorAWSProvider or BetaAnalyticsFederatedActorAzureProvider or BetaAnalyticsFederatedActorGCPProvider or BetaAnalyticsFederatedActorOIDCProvider`

  - `BetaAnalyticsFederatedActorAWSProvider object`

    - `type: "aws"`

    - `account_id: string`

      The AWS account the organization is bound to.

    - `signed_principal: string`

      The AWS-signed ARN of the IAM principal that made the requests.

  - `BetaAnalyticsFederatedActorAzureProvider object`

    - `type: "azure"`

    - `subscription_id: string`

      The Azure subscription the organization is bound to.

  - `BetaAnalyticsFederatedActorGCPProvider object`

    - `type: "gcp"`

    - `project_number: string`

      The Google Cloud project the organization is bound to.

  - `BetaAnalyticsFederatedActorOIDCProvider object`

    - `type: "oidc"`

    - `issuer: string or null`

      The federation issuer's URL.
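
The provider union is discriminated by `type`, and each variant carries a different identifying field. One way to derive a short label, as a sketch: the `provider_label` helper, the label format, and the sample values are assumptions.

```python
# Field that identifies the provider binding for each variant.
IDENTIFYING_FIELD = {
    "aws": "account_id",
    "azure": "subscription_id",
    "gcp": "project_number",
    "oidc": "issuer",  # nullable
}


def provider_label(provider: dict) -> str:
    """Hypothetical helper: format a provider as "<type>:<identifier>"."""
    kind = provider["type"]
    field = IDENTIFYING_FIELD.get(kind)
    value = provider.get(field) if field else None
    return f"{kind}:{value or 'unknown'}"


# Hypothetical sample values.
gcp_label = provider_label({"type": "gcp", "project_number": "123"})  # "gcp:123"
oidc_label = provider_label({"type": "oidc", "issuer": None})  # "oidc:unknown"
```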

### Beta Analytics Grouped Cost Type

- `BetaAnalyticsGroupedCostType = "code_execution" or "session_usage" or "tokens" or "web_search"`

  - `"code_execution"`

  - `"session_usage"`

  - `"tokens"`

  - `"web_search"`

### Beta Analytics Inference Geo Filter

- `BetaAnalyticsInferenceGeoFilter = "global" or "not_available" or "us"`

  - `"global"`

  - `"not_available"`

  - `"us"`

### Beta Analytics Lines Of Code

- `BetaAnalyticsLinesOfCode object`

  Lines of code added and removed via Claude Code.

  - `added_count: number`

    Lines of code added

  - `removed_count: number`

    Lines of code removed

### Beta Analytics Office Metrics

- `BetaAnalyticsOfficeMetrics object`

  Office Agent activity metrics for a single user on a given day, broken out by Office product.

  - `excel: BetaAnalyticsOfficeProductMetrics`

    Office Agent activity metrics for a single user on a given day within one Office product.

    - `connectors_used_count: number`

      Number of MCP connector invocations

    - `distinct_connectors_used_count: number or null`

      Number of distinct MCP connectors used. Approximate (typical error <2%) in date-range mode. Null on aggregated rows where a distinct count cannot be computed.

    - `distinct_session_count: number or null`

      Number of distinct Office Agent sessions. Approximate (typical error <2%) in date-range mode. Null on aggregated rows where a distinct count cannot be computed.

    - `distinct_skills_used_count: number or null`

      Number of distinct skills used. Approximate (typical error <2%) in date-range mode. Null on aggregated rows where a distinct count cannot be computed.

    - `message_count: number`

      Number of messages sent

    - `skills_used_count: number`

      Number of skill invocations

  - `outlook: BetaAnalyticsOfficeProductMetrics`

    Office Agent activity metrics for a single user on a given day within one Office product.

  - `powerpoint: BetaAnalyticsOfficeProductMetrics`

    Office Agent activity metrics for a single user on a given day within one Office product.

  - `word: BetaAnalyticsOfficeProductMetrics`

    Office Agent activity metrics for a single user on a given day within one Office product.
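
All four products share one shape, so a per-user total across Office can be built by looping over them. A minimal sketch, assuming message and invocation counts add up across products; the `distinct_*` fields are left out on the assumption that the same connector or skill may appear in several products. The `office_totals` helper and sample values are hypothetical.

```python
PRODUCTS = ("excel", "outlook", "powerpoint", "word")
# Assumption: these plain counts are additive across products.
ADDITIVE_FIELDS = ("message_count", "connectors_used_count", "skills_used_count")


def office_totals(metrics: dict) -> dict:
    """Hypothetical helper: sum each additive field over the four products."""
    return {
        field: sum(metrics[product][field] for product in PRODUCTS)
        for field in ADDITIVE_FIELDS
    }


# Hypothetical values, in ADDITIVE_FIELDS order (distinct_* fields omitted).
raw = {
    "excel": (5, 2, 1),
    "outlook": (3, 1, 0),
    "powerpoint": (0, 0, 0),
    "word": (2, 0, 4),
}
sample = {name: dict(zip(ADDITIVE_FIELDS, vals)) for name, vals in raw.items()}
totals = office_totals(sample)
```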

### Beta Analytics Office Product Metrics

- `BetaAnalyticsOfficeProductMetrics object`

  Office Agent activity metrics for a single user on a given day within one Office product.

  - `connectors_used_count: number`

    Number of MCP connector invocations

  - `distinct_connectors_used_count: number or null`

    Number of distinct MCP connectors used. Approximate (typical error <2%) in date-range mode. Null on aggregated rows where a distinct count cannot be computed.

  - `distinct_session_count: number or null`

    Number of distinct Office Agent sessions. Approximate (typical error <2%) in date-range mode. Null on aggregated rows where a distinct count cannot be computed.

  - `distinct_skills_used_count: number or null`

    Number of distinct skills used. Approximate (typical error <2%) in date-range mode. Null on aggregated rows where a distinct count cannot be computed.

  - `message_count: number`

    Number of messages sent

  - `skills_used_count: number`

    Number of skill invocations

### Beta Analytics Order

- `BetaAnalyticsOrder = "asc" or "desc"`

  Sort direction: `asc` or `desc`. Applies to `order_by`, or to the endpoint's default sort field when `order_by` is omitted. Defaults to `asc` for the endpoint's sort column and to `desc` when `order_by` names a metric (a top-N ranking).

  - `"asc"`

  - `"desc"`
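
The default-direction rule can be sketched as a small function. The `effective_order` helper is hypothetical, and the `METRIC_FIELDS` set lists the metrics the skills endpoint accepts in `order_by` (valid `order_by` values depend on the endpoint).

```python
from typing import Optional

# Sortable metric names for the skills endpoint, whose default sort field is `skill_name`.
METRIC_FIELDS = {
    "attributed_list_price",
    "distinct_user_count",
    "estimated_overage_spend",
    "invocation_count",
}


def effective_order(order: Optional[str], order_by: Optional[str]) -> str:
    """Hypothetical helper: predict the sort direction for a request."""
    if order is not None:
        return order  # an explicit direction is used as given
    # Metrics rank highest first; the endpoint's sort column sorts ascending.
    return "desc" if order_by in METRIC_FIELDS else "asc"


top_n = effective_order(None, "invocation_count")  # "desc"
default = effective_order(None, None)  # "asc"
```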

### Beta Analytics Plugin Activity

- `BetaAnalyticsPluginActivity object`

  Per-plugin install and invocation activity for a given day.

  With `group_by[]` set to `user_id`, `rbac_group_id`, or `product`, each row is one (plugin, user), (plugin, group), or (plugin, product) cut: the flat `user_id`, `rbac_group_id`, or `product` key identifies the cut, and the counts are scoped to it. On this endpoint, `product` is only `cowork`, `claude_code`, or `chat_cowork_unified`.

  - `claude_code_metrics: BetaAnalyticsPluginClaudeCodeMetrics`

    Claude Code activity metrics for a single plugin on a given day.

    - `distinct_session_plugin_used_count: number or null`

      Number of distinct Claude Code sessions in which the plugin was invoked. Null on aggregated rows where a distinct count cannot be computed.

  - `cowork_metrics: BetaAnalyticsPluginCoworkMetrics`

    Cowork activity metrics for a single plugin on a given day.

    - `distinct_session_plugin_used_count: number or null`

      Number of distinct Cowork sessions in which the plugin was invoked. Null on aggregated rows where a distinct count cannot be computed.

  - `distinct_user_count: number`

    Number of distinct users with recorded install or invocation activity for the plugin on the requested day (install-only users count). In date-range mode, it is recomputed as an exact distinct count over the requested window, never a sum of per-day values.

  - `install_count: number or null`

    Number of distinct users who installed the plugin on the requested day. In date-range mode, it is recomputed as an exact distinct count over the requested window, never a sum of per-day values.

  - `invocation_count: number`

    Number of plugin invocations on the requested day

  - `organization_plugin_id: string or null`

    ID of the organization's own plugin that matches this row, or null if there's no match or the ID is unknown. The Plugins API uses the same ID. Usage reported for this ID may include other plugins with the same name. A future API version will move this ID to `plugin_id`.

  - `plugin_id: string or null`

    Same as `qualified_plugin_name`. A future API version will return the plugin's ID here instead.

  - `plugin_name: string`

    Name of the plugin

  - `qualified_plugin_name: string or null`

    Plugin and marketplace name (e.g. `serena@claude-plugins-official`). Null if it isn't known.

  - `chat_cowork_unified_metrics: optional BetaAnalyticsPluginChatCoworkUnifiedMetrics or null`

    Plugin use recorded while members had Chat and Cowork unified (Cowork's features inside claude.ai chat) turned on. A count is null in date-range mode where it cannot be computed. Omitted from the response where Chat and Cowork unified is not available.

    - `distinct_session_plugin_used_count: number or null`

      Same measure as `cowork_metrics.distinct_session_plugin_used_count`, for activity recorded while members had Chat and Cowork unified turned on. Null on aggregated rows where a distinct count cannot be computed.

  - `product: optional string or null`

    Product that produced this row's activity: one of `chat`, `claude_code`, `cowork`, `office_agent`, or `chat_cowork_unified` (Chat and Cowork unified). Present only when the request grouped by `product`. These are the canonical Cost & Usage product names; an `office_agent` row's per-surface breakdown is in its `office_metrics`.

    On `/plugins`, only `cowork`, `claude_code`, and `chat_cowork_unified` occur (the only surfaces with plugin attribution). On `/artifacts`, only `chat`, `claude_code`, `cowork`, and `chat_cowork_unified` occur (the surfaces that create artifacts). `/apps/chat/projects` does not support the product dimension (a `product` entry in `group_by[]` or `filter[]` there is rejected).

  - `rbac_group_id: optional string or null`

    Tagged RBAC group identifier (`rbac_group_...`), matching the spend-limits API spelling. Present only when the request grouped by `rbac_group_id`.

  - `rbac_group_name: optional string or null`

    Resolved RBAC group display name, returned alongside `rbac_group_id` when name resolution is available. Null if the group has been deleted or its name could not be resolved; `rbac_group_id` remains the stable key.

  - `user_id: optional string or null`

    Tagged user identifier (e.g. `user_...`). Present only when the request grouped by `user_id`.
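
Since the meaning of `plugin_id` will change in a future API version, a client that stores rows may prefer to key them on `qualified_plugin_name` plus the grouping keys. A minimal sketch; the `plugin_row_key` helper, the fallback to `plugin_name`, and the sample counts are assumptions.

```python
def plugin_row_key(row: dict) -> tuple:
    """Hypothetical helper: build a key that does not depend on plugin_id."""
    # Assumption: fall back to the bare name when the marketplace is unknown.
    name = row["qualified_plugin_name"] or row["plugin_name"]
    # Grouping keys are absent unless requested, so read them with .get().
    return (name, row.get("user_id"), row.get("rbac_group_id"), row.get("product"))


# Hypothetical row from a request grouped by product (other fields omitted).
row = {
    "plugin_name": "serena",
    "qualified_plugin_name": "serena@claude-plugins-official",
    "product": "cowork",
    "invocation_count": 7,
}
key = plugin_row_key(row)
```

The fallback can merge different plugins that share a name, so keys built from it are best treated as approximate.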

### Beta Analytics Plugin Chat Cowork Unified Metrics

- `BetaAnalyticsPluginChatCoworkUnifiedMetrics object`

  A plugin's use in Cowork sessions recorded while members had Chat and Cowork unified turned on.

  - `distinct_session_plugin_used_count: number or null`

    Same measure as `cowork_metrics.distinct_session_plugin_used_count`, for activity recorded while members had Chat and Cowork unified turned on. Null on aggregated rows where a distinct count cannot be computed.

### Beta Analytics Plugin Claude Code Metrics

- `BetaAnalyticsPluginClaudeCodeMetrics object`

  Claude Code activity metrics for a single plugin on a given day.

  - `distinct_session_plugin_used_count: number or null`

    Number of distinct Claude Code sessions in which the plugin was invoked. Null on aggregated rows where a distinct count cannot be computed.

### Beta Analytics Plugin Cowork Metrics

- `BetaAnalyticsPluginCoworkMetrics object`

  Cowork activity metrics for a single plugin on a given day.

  - `distinct_session_plugin_used_count: number or null`

    Number of distinct Cowork sessions in which the plugin was invoked. Null on aggregated rows where a distinct count cannot be computed.

### Beta Analytics Plugin Group By

- `BetaAnalyticsPluginGroupBy = "product" or "rbac_group_id" or "user_id"`

  A dimension to group plugin activity by.

  - `"product"`

  - `"rbac_group_id"`

  - `"user_id"`
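
These values are passed through the `group_by[]` query parameter. A sketch of validating and encoding them, assuming multiple values are sent as repeated keys; the `group_by_query` helper is hypothetical.

```python
from urllib.parse import urlencode

PLUGIN_GROUP_BY = {"product", "rbac_group_id", "user_id"}


def group_by_query(dimensions: list[str]) -> str:
    """Hypothetical helper: validate dimensions and build the query string."""
    unknown = set(dimensions) - PLUGIN_GROUP_BY
    if unknown:
        raise ValueError(f"unsupported group_by[] values: {sorted(unknown)}")
    # Assumption: list values are encoded as repeated group_by[] keys.
    return urlencode({"group_by[]": dimensions}, doseq=True)


query = group_by_query(["product"])  # "group_by%5B%5D=product"
```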

### Beta Analytics Product Filter

- `BetaAnalyticsProductFilter = "chat" or "chat_cowork_unified" or "claude-tag" or 7 more`

  Publicly documented product surfaces. `claude-tag` is Claude Tag, the Claude product in Slack. `chat_cowork_unified` is Chat and Cowork unified, Cowork's features inside claude.ai chat: chat and Cowork usage by a member who has it turned on is reported under this value instead of `chat` or `cowork`. It is accepted as a filter only where Chat and Cowork unified is available. `claude_meetings` is work that Claude Meetings runs for the organization rather than for a user account. Some of that work is reported under `claude_code` instead, including work from before the organization's reports began to show `claude_meetings`. Other Claude Meetings usage, such as Claude using a member's connectors in a meeting, is reported as a member's own usage and not under `claude_meetings`. `science` is Claude Science. Use of the Claude Science plugin in chat and Cowork can be reported under `chat`, `cowork`, or `chat_cowork_unified` instead.

  - `"chat"`

  - `"chat_cowork_unified"`

  - `"claude-tag"`

  - `"claude_code"`

  - `"claude_design"`

  - `"claude_in_chrome"`

  - `"claude_meetings"`

  - `"cowork"`

  - `"office_agent"`

  - `"science"`
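
Because `chat_cowork_unified` replaces `chat` and `cowork` for members who turn it on, a combined chat and Cowork figure needs all three values. A minimal sketch over hypothetical rows grouped by `product` only, so `requests` is assumed to be non-null; the helper name is also hypothetical.

```python
CHAT_AND_COWORK = {"chat", "cowork", "chat_cowork_unified"}


def chat_and_cowork_requests(rows: list[dict]) -> int:
    """Hypothetical helper: total requests across the three related surfaces."""
    return sum(row["requests"] for row in rows if row["product"] in CHAT_AND_COWORK)


# Hypothetical rows; product is None when usage cannot be attributed.
rows = [
    {"product": "chat", "requests": 10},
    {"product": "cowork", "requests": 5},
    {"product": "chat_cowork_unified", "requests": 7},
    {"product": "claude_code", "requests": 20},
    {"product": None, "requests": 3},
]
combined = chat_and_cowork_requests(rows)  # 22
```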

### Beta Analytics Project Activity

- `BetaAnalyticsProjectActivity object`

  Per-project activity data for a given day.

  - `created_at: string or null`

    Project creation timestamp in RFC 3339 format. Null if the project was deleted before attribution was recorded.

    format: date-time

  - `created_by: BetaAnalyticsUser or null`

    User who created the project. Null if the project was deleted before attribution was recorded, or if the creator's account no longer exists.

    - `type: "user"`

      Object type. Always `user`.

      default: user

    - `id: string`

      Tagged user identifier (e.g. `user_...`)

    - `email_address: string`

      Email address of the user

  - `distinct_conversation_count: number or null`

    Number of distinct conversations in the project. Null on aggregated rows where a distinct count cannot be computed.

  - `distinct_user_count: number`

    Number of distinct users who used the project on the requested day. In date-range mode, it is recomputed as an exact distinct count over the requested window, never a sum of per-day values.

  - `message_count: number`

    Number of messages sent in the project on the requested day

  - `project_id: string`

    Tagged project identifier (e.g. `claude_proj_...`)

  - `project_name: string`

    Name of the project

  - `rbac_group_id: optional string or null`

    Tagged RBAC group identifier (`rbac_group_...`), matching the spend-limits API spelling. Present only when the request grouped by `rbac_group_id`.

  - `rbac_group_name: optional string or null`

    Resolved RBAC group display name, returned alongside `rbac_group_id` when name resolution is available. Null if the group has been deleted or its name could not be resolved; `rbac_group_id` remains the stable key.

  - `user_id: optional string or null`

    Tagged user identifier (e.g. `user_...`). Present only when the request grouped by `user_id`.

### Beta Analytics Project Creator Actor

- `BetaAnalyticsProjectCreatorActor object`

  The user who created the project, identified by user ID and email address.

  - `type: "user_actor"`

    Actor type. Always `user_actor`.

    default: user_actor

  - `email_address: string`

    Email address of the user

  - `user_id: string`

    Tagged user identifier (e.g. `user_...`)

### Beta Analytics Project Group By

- `BetaAnalyticsProjectGroupBy = "rbac_group_id" or "user_id"`

  A dimension to group chat project activity by.

  - `"rbac_group_id"`

  - `"user_id"`

### Beta Analytics Report User Actor

- `BetaAnalyticsReportUserActor object`

  - `type: "user_actor"`

    Actor type. Always `"user_actor"`.

  - `deleted: boolean`

    True when the account has been deleted, or when the user is no longer a member of the organization or its associated organizations (for example, their membership was removed or they were deprovisioned via your identity provider). `email_address` and `name` follow the rules described on those fields. The `user_id` is still populated for reconciliation.

  - `email_address: string or null`

    The user's current email address, including for most users who are no longer members of the organization. Null when the account has been deleted and for system-minted service accounts. Can also be withheld (null) for a user who is no longer a member.

  - `name: string or null`

    The user's current full name. `"Deleted User"` when the account has been deleted, or when the user is no longer a member and the organization hides removed users' names. Otherwise null when the user has not set one, or when `email_address` is withheld.

  - `user_id: string`

    Tagged user ID.
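
Both `name` and `email_address` can be null, while `user_id` is always populated, which suggests a fallback order for display. A sketch under that reading; the `actor_label` helper, the `(removed)` suffix, and the sample actors are hypothetical.

```python
def actor_label(actor: dict) -> str:
    """Hypothetical helper: pick the most readable label available."""
    label = actor["name"] or actor["email_address"] or actor["user_id"]
    # deleted covers both deleted accounts and users who left the organization.
    return f"{label} (removed)" if actor["deleted"] else label


# Hypothetical actors.
member = {"deleted": False, "name": None,
          "email_address": "dev@example.com", "user_id": "user_a"}
former = {"deleted": True, "name": None,
          "email_address": None, "user_id": "user_b"}

labels = [actor_label(member), actor_label(former)]
# ["dev@example.com", "user_b (removed)"]
```

Labels such as `"Deleted User"` are not unique, so joins and reconciliation should use `user_id`.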

### Beta Analytics Science Metrics

- `BetaAnalyticsScienceMetrics object`

  Claude Science activity metrics for a single user on a given day.

  - `delegation_count: number`

    Number of delegations (handoffs to a specialized agent) in Claude Science sessions

  - `distinct_session_count: number or null`

    Number of distinct Claude Science sessions. Approximate (typical error <2%) in date-range mode. Null on aggregated rows where a distinct count cannot be computed.

  - `message_count: number`

    Number of messages sent in Claude Science sessions

  - `remote_compute_job_count: number`

    Number of remote compute jobs launched from Claude Science sessions

  - `skills_used_count: number`

    Total number of skill invocations in Claude Science sessions

### Beta Analytics Server Tool Use

- `BetaAnalyticsServerToolUse object`

  - `web_search_requests: number`

    The number of web search requests made.

### Beta Analytics Service Account Actor

- `BetaAnalyticsServiceAccountActor object`

  - `type: "service_account_actor"`

  - `service_account_id: string`

    Tagged service account ID.

### Beta Analytics Service Tier

- `BetaAnalyticsServiceTier = "batch" or "flex" or "flex_discount" or 3 more`

  - `"batch"`

  - `"flex"`

  - `"flex_discount"`

  - `"priority"`

  - `"priority_on_demand"`

  - `"standard"`

### Beta Analytics Session Project Activity

- `BetaAnalyticsSessionProjectActivity object`

  Per-project activity data for a given day, for projects in the new projects experience.

  - `attributed_list_price: string or null`

    List-price (rate-card) value of the requests that sessions made in this project, as a decimal string in the minor unit of `currency`. The value is undiscounted and does not reconcile to billed spend. Null under the same conditions as `estimated_overage_spend`.

  - `created_at: string or null`

    Project creation timestamp in RFC 3339 format. Null if no creation was recorded.

    format: date-time

  - `created_by: BetaAnalyticsProjectCreatorActor or null`

    User who created the project. Null if no creation was recorded, or if the creator's account no longer exists.

    - `type: "user_actor"`

      Actor type. Always `user_actor`.

      default: user_actor

    - `email_address: string`

      Email address of the user

    - `user_id: string`

      Tagged user identifier (e.g. `user_...`)

  - `currency: string or null`

    Currency for this row's monetary fields (`estimated_overage_spend` and `attributed_list_price`), as an uppercase ISO 4217 code. Always `"USD"` when either amount is populated; null whenever both amounts are null.

  - `distinct_session_count: number or null`

    Number of sessions (the project chat or a thread) that made at least one request to Claude. A failed or cancelled request counts only if its list price is above zero. Null on aggregated rows where a distinct count cannot be computed.

  - `distinct_user_count: number`

    Number of distinct users with activity in the project on the requested day. In date-range mode, it is recomputed as an exact distinct count over the requested window, never a sum of per-day values. A user has activity if they sent a message, or if a session or routine they started made a request to Claude. A failed or cancelled request counts only if its list price is above zero.

  - `estimated_overage_spend: string or null`

    Estimated overage spend attributed to this project, as a decimal string in the minor unit of `currency` (cents for USD). For each product these sessions billed under, each member's daily post-discount, pre-credit metered overage spend is allocated across that member's projects, in proportion to the list price of the requests the member's sessions made in each project. Usage outside a project is not represented. This is an estimate, not a billing figure. Null when spend reporting is not enabled for this organization or spend data is temporarily unavailable. Date-range rollup mode returns the sum over the window.

  - `message_count: number`

    Number of messages users sent in the project on the requested day

  - `project_id: string`

    Tagged project identifier (e.g. `chan_...`)

  - `project_name: string or null`

    Name a member gave the project. Null when there is no name to show: the project has no name, is private, is deleted, or cannot be resolved.

  - `project_status: BetaAnalyticsSessionProjectStatus or null`

    Current state of the project, not its state on the requested day: `active` or `archived`, or null when the project is deleted or cannot be resolved. More values may be added.

    - `"active"`

    - `"archived"`

  - `product: optional string or null`

    Product the project's usage bills under for its whole life, set when the project is created: `claude_code` or `chat_cowork_unified` (Chat and Cowork unified). Omitted when the product is not known. More values may be added. Not a `group_by[]` or `filter[]` dimension here.

  - `rbac_group_id: optional string or null`

    Tagged RBAC group identifier (`rbac_group_...`), matching the spend-limits API spelling. Present only when the request grouped by `rbac_group_id`.

  - `rbac_group_name: optional string or null`

    Resolved RBAC group display name, returned alongside `rbac_group_id` when name resolution is available. Null if the group has been deleted or its name could not be resolved; `rbac_group_id` remains the stable key.

  - `user_id: optional string or null`

    Tagged user identifier (e.g. `user_...`). Present only when the request grouped by `user_id`.
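
The proportional allocation behind `estimated_overage_spend` can be sketched for one member, one product, and one day, along with converting a minor-unit string to dollars. The helpers and amounts are hypothetical, and usage outside a project is not represented; the server's exact rounding is not documented here.

```python
from decimal import Decimal


def allocate(overage_minor: str, list_price_by_project: dict) -> dict:
    """Hypothetical helper: split overage in proportion to list price."""
    prices = {p: Decimal(v) for p, v in list_price_by_project.items()}
    # Split across the member's projects by the list price of the requests made in each.
    total = sum(prices.values())
    if total == 0:
        return {p: Decimal(0) for p in prices}
    return {p: Decimal(overage_minor) * v / total for p, v in prices.items()}


def cents_to_dollars(amount_minor: str) -> Decimal:
    """Hypothetical helper: parse with Decimal to avoid binary float error."""
    return Decimal(amount_minor) / 100


# Hypothetical: 900 cents of overage, list prices of 300 and 600 cents.
shares = allocate("900", {"chan_a": "300", "chan_b": "600"})  # 300 and 600 cents
dollars = cents_to_dollars("1250.5")  # 12.505 dollars
```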

### Beta Analytics Session Project Group By

- `BetaAnalyticsSessionProjectGroupBy = "rbac_group_id" or "user_id"`

  A dimension to group project activity by.

  - `"rbac_group_id"`

  - `"user_id"`

### Beta Analytics Session Project Status

- `BetaAnalyticsSessionProjectStatus = "active" or "archived"`

  - `"active"`

  - `"archived"`
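
The `project_status` field can also be null, and more values may be added, so clients may want to tolerate unrecognized states. A minimal sketch; the `status_bucket` helper and its two fallback labels are hypothetical.

```python
from typing import Optional

KNOWN_STATUSES = {"active", "archived"}


def status_bucket(status: Optional[str]) -> str:
    """Hypothetical helper: map project_status to a reporting bucket."""
    if status is None:
        return "deleted_or_unresolved"
    # Unrecognized values go to a catch-all bucket instead of raising.
    return status if status in KNOWN_STATUSES else "unrecognized"


buckets = [status_bucket(s) for s in ("active", None, "some_future_value")]
```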

### Beta Analytics Single Day Activity Summary

- `BetaAnalyticsSingleDayActivitySummary object`

  Per-day entry in the `/summaries` response.

  - `assigned_seat_count: number or null`

    Number of seats currently assigned to members. Null when the response is scoped to an RBAC group, because seat assignment is organization-wide and has no per-group equivalent.

  - `cowork_daily_active_user_count: number`

    Number of users with Cowork activity on the requested day

  - `cowork_monthly_active_user_count: number`

    Number of users with Cowork activity in the 30-day rolling window

  - `cowork_weekly_active_user_count: number`

    Number of users with Cowork activity in the 7-day rolling window

  - `daily_active_user_count: number`

    Number of users with token consumption on the requested day

  - `daily_adoption_rate: number or null`

    Percentage of assigned seats with activity on the requested day (`DAU / assigned_seat_count * 100`). Null when the response is scoped to an RBAC group.

  - `ending_at: string`

    End of the aggregation period (exclusive), UTC midnight in RFC 3339 format (e.g. `2026-01-16T00:00:00Z`).

    format: date-time

  - `monthly_active_user_count: number`

    Number of users with token consumption in the 30-day rolling window

  - `monthly_adoption_rate: number or null`

    Percentage of assigned seats with activity in the 30-day rolling window (`MAU / assigned_seat_count * 100`). Null when the response is scoped to an RBAC group.

  - `pending_invite_count: number or null`

    Number of pending invitations to join the organization. Null when the response is scoped to an RBAC group.

  - `starting_at: string`

    Start of the aggregation period (inclusive), UTC midnight in RFC 3339 format (e.g. `2026-01-15T00:00:00Z`).

    format: date-time

  - `weekly_active_user_count: number`

    Number of users with token consumption in the 7-day rolling window

  - `weekly_adoption_rate: number or null`

    Percentage of assigned seats with activity in the 7-day rolling window (`WAU / assigned_seat_count * 100`). Null when the response is scoped to an RBAC group.

  - `chat_cowork_unified_daily_active_user_count: optional number or null`

    Number of users with activity in Chat and Cowork unified on the requested day. Omitted from the response where Chat and Cowork unified is not available.

  - `chat_cowork_unified_monthly_active_user_count: optional number or null`

    Number of users with activity in Chat and Cowork unified in the 28-day rolling window (30 days when the request filters by `rbac_group_id`). Omitted from the response where Chat and Cowork unified is not available.

  - `chat_cowork_unified_weekly_active_user_count: optional number or null`

    Number of users with activity in Chat and Cowork unified in the 7-day rolling window. Omitted from the response where Chat and Cowork unified is not available.

  - `chat_daily_active_user_count: optional number or null`

    Number of users with claude.ai (chat) activity on the requested day. Omitted from the response while the per-product breakdown is not enabled for this organization.

  - `chat_monthly_active_user_count: optional number or null`

    Number of users with claude.ai (chat) activity in the 30-day rolling window. Omitted from the response while the per-product breakdown is not enabled for this organization.

  - `chat_weekly_active_user_count: optional number or null`

    Number of users with claude.ai (chat) activity in the 7-day rolling window. Omitted from the response while the per-product breakdown is not enabled for this organization.

  - `claude_code_daily_active_user_count: optional number or null`

    Number of users with Claude Code activity on the requested day. Omitted from the response while the per-product breakdown is not enabled for this organization.

  - `claude_code_monthly_active_user_count: optional number or null`

    Number of users with Claude Code activity in the 30-day rolling window. Omitted from the response while the per-product breakdown is not enabled for this organization.

  - `claude_code_weekly_active_user_count: optional number or null`

    Number of users with Claude Code activity in the 7-day rolling window. Omitted from the response while the per-product breakdown is not enabled for this organization.

  - `claude_design_daily_active_user_count: optional number or null`

    Number of users with Claude Design activity on the requested day. Omitted from the response while the per-product breakdown is not enabled for this organization.

  - `claude_design_monthly_active_user_count: optional number or null`

    Number of users with Claude Design activity in the 30-day rolling window. Omitted from the response while the per-product breakdown is not enabled for this organization.

  - `claude_design_weekly_active_user_count: optional number or null`

    Number of users with Claude Design activity in the 7-day rolling window. Omitted from the response while the per-product breakdown is not enabled for this organization.

  - `claude_tag_daily_active_user_count: optional number or null`

    Number of Slack users active in Claude Tag on the requested day. Counts distinct Slack users, including users who have not linked a Claude account, so it can exceed `daily_active_user_count` and `assigned_seat_count`. Null on a day with no measured value, when Claude Tag data cannot be read for the request, and when the response is scoped to an RBAC group, because an unlinked user belongs to no group. Omitted from the response on deployments that do not offer Claude Tag reporting.

  - `claude_tag_monthly_active_user_count: optional number or null`

    Number of Slack users active in Claude Tag in the 28-day rolling window. Counts distinct Slack users, including users who have not linked a Claude account, so it can exceed `daily_active_user_count` and `assigned_seat_count`. Null on a day with no measured value, when Claude Tag data cannot be read for the request, and when the response is scoped to an RBAC group, because an unlinked user belongs to no group. Omitted from the response on deployments that do not offer Claude Tag reporting.

  - `claude_tag_weekly_active_user_count: optional number or null`

    Number of Slack users active in Claude Tag in the 7-day rolling window. Counts distinct Slack users, including users who have not linked a Claude account, so it can exceed `daily_active_user_count` and `assigned_seat_count`. Null on a day with no measured value, when Claude Tag data cannot be read for the request, and when the response is scoped to an RBAC group, because an unlinked user belongs to no group. Omitted from the response on deployments that do not offer Claude Tag reporting.

  - `office_agent_daily_active_user_count: optional number or null`

    Number of users with Claude in Office activity on the requested day. Omitted from the response while the per-product breakdown is not enabled for this organization.

  - `office_agent_monthly_active_user_count: optional number or null`

    Number of users with Claude in Office activity in the 30-day rolling window. Omitted from the response while the per-product breakdown is not enabled for this organization.

  - `office_agent_weekly_active_user_count: optional number or null`

    Number of users with Claude in Office activity in the 7-day rolling window. Omitted from the response while the per-product breakdown is not enabled for this organization.

  - `science_daily_active_user_count: optional number or null`

    Number of users with Claude Science activity on the requested day. Omitted from the response while the per-product breakdown is not enabled for this organization.

  - `science_entitled_user_count: optional number or null`

    Number of users with a Claude Science seat entitlement (per-seat RBAC) at the time of the daily snapshot. This is the top of the Claude Science adoption funnel and is independent of the org-level Claude Science toggle. Null when the response is scoped to an RBAC group, because entitlement is org-wide and has no per-group analogue. Omitted from the response while the per-product breakdown is not enabled for this organization.

  - `science_monthly_active_user_count: optional number or null`

    Number of users with Claude Science activity in the 30-day rolling window. Omitted from the response while the per-product breakdown is not enabled for this organization.

  - `science_weekly_active_user_count: optional number or null`

    Number of users with Claude Science activity in the 7-day rolling window. Omitted from the response while the per-product breakdown is not enabled for this organization.
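
The adoption-rate formulas and the difference between an omitted field and a null one can be sketched as follows. This is a minimal illustration, not SDK code: the helper names and sample values are hypothetical, the response is assumed to be parsed into a plain `dict`, and returning `None` when there is no usable seat count is an assumption.

```python
from typing import Any, Optional


def adoption_rate(active_users: int, assigned_seats: Optional[int]) -> Optional[float]:
    """Hypothetical helper: active / assigned_seat_count * 100."""
    # Assumption: no rate is defined when the seat count is missing or zero.
    if not assigned_seats:
        return None
    return active_users / assigned_seats * 100


def field_state(row: dict[str, Any], field: str) -> str:
    """Hypothetical helper: tell an omitted field apart from a null one."""
    if field not in row:
        return "omitted"  # e.g. per-product breakdown not enabled
    if row[field] is None:
        return "null"  # e.g. response scoped to an RBAC group
    return "present"


# Made-up sample row.
summary = {
    "assigned_seat_count": 160,
    "weekly_active_user_count": 40,
    "claude_tag_weekly_active_user_count": None,
}

print(adoption_rate(summary["weekly_active_user_count"], summary["assigned_seat_count"]))  # 25.0
print(field_state(summary, "claude_tag_weekly_active_user_count"))  # null
print(field_state(summary, "chat_weekly_active_user_count"))  # omitted
```

Keeping the two states separate avoids charting "not reported" as zero activity.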

### Beta Analytics Skill Activity

- `BetaAnalyticsSkillActivity object`

  Per-skill activity data for a given day.

  - `attributed_list_price: string or null`

    List-price (rate-card) value of the member requests attributed to this skill, as a decimal string in the minor unit of `currency` (cents for USD). It comes from Claude Code, Cowork, and Office Agent request-level attribution and measures the value of requests that involved the skill, not the skill's incremental cost. Unlike `estimated_overage_spend`, it reflects usage value regardless of how the usage was funded (seat-covered usage counts), but it is undiscounted and does not tie to billed spend or the organization's spend reporting.

    claude.ai chat usage carries no request-level attribution and contributes nothing: the field is null on `chat` product rows, and on ungrouped rows it covers only the Claude Code, Cowork, and Office Agent share (null when no attributable usage exists). It is also null under the same conditions as `estimated_overage_spend`: when spend reporting is not enabled for this organization, and on `office_agent` product cuts dated before 2026-06-18 (the Office Agent attribution data-start). `"0"` means attributable usage existed but none was attributed to this skill.

    Addable across days: date-range rollup mode returns the window's sum. On `group_by[]` and `filter[]` shapes, both amounts can total below the ungrouped value for the same skill over the same date or range, because spend attributed to a member–skill pair with no counted usage on that day is excluded from those cuts.

  - `chat_metrics: BetaAnalyticsSkillChatMetrics`

    Claude.ai activity metrics for a single skill on a given day.

    - `distinct_conversation_skill_used_count: number or null`

      Number of distinct conversations in which the skill was used. A skill counts as used only when it is explicitly activated — the model (or the user, via the skill's slash command) invokes it, reading its instructions into context as part of that activation. Skills that are merely installed or listed as available, or whose content reaches the context without an activation (preloaded, hook-injected, or read as a plain file), are not counted. Approximate (typical error <2%) in date-range mode. Null on aggregated rows where a distinct count cannot be computed.

  - `claude_code_metrics: BetaAnalyticsSkillClaudeCodeMetrics`

    Claude Code activity metrics for a single skill on a given day.

    - `distinct_session_skill_used_count: number or null`

      Number of distinct Claude Code sessions in which the skill was used. A skill counts as used only when it is explicitly activated — the model (or the user, via the skill's slash command) invokes it, reading its instructions into context as part of that activation. Skills that are merely installed or listed as available, or whose content reaches the context without an activation (preloaded, hook-injected, or read as a plain file), are not counted. Approximate (typical error <2%) in date-range mode. Null on aggregated rows where a distinct count cannot be computed.

  - `cowork_metrics: BetaAnalyticsSkillCoworkMetrics`

    Cowork activity metrics for a single skill on a given day.

    - `distinct_session_skill_used_count: number or null`

      Number of distinct Cowork sessions in which the skill was used. A skill counts as used only when it is explicitly activated — the model (or the user, via the skill's slash command) invokes it, reading its instructions into context as part of that activation. Skills that are merely installed or listed as available, or whose content reaches the context without an activation (preloaded, hook-injected, or read as a plain file), are not counted. Approximate (typical error <2%) in date-range mode. Null on aggregated rows where a distinct count cannot be computed.

  - `currency: string or null`

    Currency for this row's monetary fields (`estimated_overage_spend` and `attributed_list_price`), as an uppercase ISO 4217 code. Always `"USD"` when either amount is populated; null whenever both amounts are null.

  - `distinct_user_count: number`

    Number of distinct users who used the skill on the requested day, or, in date-range mode, over the requested window — recomputed as an exact distinct count over the window, never a sum of per-day values. A skill counts as used only when it is explicitly activated — the model (or the user, via the skill's slash command) invokes it, reading its instructions into context as part of that activation. Skills that are merely installed or listed as available, or whose content reaches the context without an activation (preloaded, hook-injected, or read as a plain file), are not counted.

  - `enable_count: number or null`

    Number of distinct accounts that enabled this skill on the requested day (claude.ai only; the skill analog of plugin `install_count`). Null when enable reporting is not enabled for this organization. Because the count is org-wide and would be misleading on per-cut rows, it is also null when the request scopes to `user_id`, `rbac_group_id`, or `product` via `group_by[]` or `filter[]`. This is a distinct count, not an event count: summing across days double-counts members who enable the skill on more than one day, so it is null in date-range rollup mode (`starting_date`/`ending_date`) as well.

  - `estimated_overage_spend: string or null`

    Estimated overage spend attributed to this skill, as a decimal string in the minor unit of `currency` (cents for USD; `"1250"` is $12.50, and fractional cents are possible). It allocates each member's daily post-discount, pre-credit metered overage spend across the skills the member used. The cost basis is the same as the organization's spend reporting and the Cost & Usage API, so per-skill figures are directly comparable. Spend with no skill attribution (including any member-day without skill invocations) is not represented, so skill rows sum to at most those totals.

    Overage only: usage covered by included seat allowances bills nothing and allocates $0 here; see `attributed_list_price` for the funding-independent usage-value companion. Claude Code, Cowork, and Office Agent spend use request-level skill attribution; claude.ai chat spend is approximated proportionally to skill-invoking messages. This is an estimate, not a billing number, and it is the cost of the requests or messages that involved the skill, not the skill's incremental cost (the same request would still have cost something without the skill active).

    `"0"` means no overage spend was attributed. Null when spend reporting is not enabled for this organization, and on `office_agent` product cuts dated before 2026-06-18 (the Office Agent attribution data-start). Addable across days: date-range rollup mode (`starting_date`/`ending_date`) returns the window's sum. With `group_by[]=user_id`, each row carries the user's own attributed spend. On `group_by[]` and `filter[]` shapes, both amounts can total below the ungrouped value for the same skill over the same date or range, because spend attributed to a member–skill pair with no counted usage on that day is excluded from those cuts.

  - `invocation_count: number or null`

    Total number of times this skill was invoked on the requested day (the skill analog of plugin `invocation_count`). `distinct_user_count` counts users; this field counts uses. A skill counts as used only when it is explicitly activated: the model (or the user, via the skill's slash command) invokes it, reading its instructions into context as part of that activation. Skills that are merely installed or listed as available, or whose content reaches the context without an activation (preloaded, hook-injected, or read as a plain file), are not counted. Null when invocation reporting is not enabled for this organization. Sum across a date range for total uses in the window; date-range rollup mode (`starting_date`/`ending_date`) returns this sum directly.

  - `office_metrics: BetaAnalyticsSkillOfficeMetrics`

    Office Agent activity metrics for a single skill on a given day, broken out by Office product.

    - `excel: BetaAnalyticsSkillOfficeProductMetrics`

      Office Agent activity metrics for a single skill on a given day within one Office product.

      - `distinct_session_skill_used_count: number or null`

        Number of distinct Office Agent sessions in which the skill was used. A skill counts as used only when it is explicitly activated — the model (or the user, via the skill's slash command) invokes it, reading its instructions into context as part of that activation. Skills that are merely installed or listed as available, or whose content reaches the context without an activation (preloaded, hook-injected, or read as a plain file), are not counted. Approximate (typical error <2%) in date-range mode. Null on aggregated rows where a distinct count cannot be computed.

    - `outlook: BetaAnalyticsSkillOfficeProductMetrics`

      Office Agent activity metrics for a single skill on a given day within one Office product.

    - `powerpoint: BetaAnalyticsSkillOfficeProductMetrics`

      Office Agent activity metrics for a single skill on a given day within one Office product.

    - `word: BetaAnalyticsSkillOfficeProductMetrics`

      Office Agent activity metrics for a single skill on a given day within one Office product.

  - `plugin_id: string or null`

    ID of the plugin that the skill came from, as the Plugins API returns it. Null when the plugin is not known, and for Anthropic's plugins.

  - `share_status: "organization" or "private" or "public" or null`

    Skill share status (claude.ai only): one of `private`, `organization`, or `public`. Null for skills used only in Claude Code or Office (no per-skill share-status concept) and when share-status reporting is not yet available for the organization. Filterable via `filter[]=share_status:{value}`.

    - `"organization"`

    - `"private"`

    - `"public"`

  - `skill_display_name: string or null`

    Human-readable display name for rows whose `skill_name` is an opaque skill ID (user/organization skill types and plugin-delivered skills, whose user-defined names are generally withheld from usage reports). Names resolve for organization-shared skills and for skills delivered by the organization's own plugins (its plugin marketplaces and its library); plugin skill names are shown without their `plugin:` prefix. The literal `unknown` bucket row gets a fixed "Unknown skill" label.

    For a member's own skill (private or personal-plugin) it is null, except when the skill's owner used it from Claude Code or Cowork in the requested period; then it shows the name that client reported at the time. Apart from that, the names of members' own skills are not disclosed to analytics-key holders. Also null for Anthropic-provided plugin skills (not resolved), for an organization skill or plugin whose name can no longer be found (for example, one since deleted), when `skill_name` is already a display name, or when display-name resolution is not enabled for this organization.

  - `skill_name: string`

    Name of the skill. Can be an opaque skill ID; see `skill_display_name`.

  - `chat_cowork_unified_metrics: optional BetaAnalyticsSkillChatCoworkUnifiedMetrics or null`

    Skill use recorded while members had Chat and Cowork unified (Cowork's features inside claude.ai chat) turned on, split into chat conversations and Cowork sessions. A count is null in date-range mode where it cannot be computed. Omitted from the response where Chat and Cowork unified is not available.

    - `chat: BetaAnalyticsSkillChatCoworkUnifiedChatMetrics`

      A skill's use in chat conversations recorded while members had Chat and Cowork unified turned on.

      - `distinct_conversation_skill_used_count: number or null`

        Same measure as `chat_metrics.distinct_conversation_skill_used_count`, for activity recorded while members had Chat and Cowork unified turned on. Approximate (typical error <2%) in date-range mode. Null on aggregated rows where a distinct count cannot be computed.

    - `sessions: BetaAnalyticsSkillChatCoworkUnifiedSessionsMetrics`

      A skill's use in Cowork sessions recorded while members had Chat and Cowork unified turned on.

      - `distinct_session_skill_used_count: number or null`

        Same measure as `cowork_metrics.distinct_session_skill_used_count`, for activity recorded while members had Chat and Cowork unified turned on. Approximate (typical error <2%) in date-range mode. Null on aggregated rows where a distinct count cannot be computed.

  - `product: optional string or null`

    Product that produced this row's activity: one of `chat`, `claude_code`, `cowork`, `office_agent`, or `chat_cowork_unified` (Chat and Cowork unified). These are the canonical Cost & Usage product names; an `office_agent` row's per-surface breakdown is in its `office_metrics`. On `/plugins`, only `cowork`, `claude_code`, and `chat_cowork_unified` occur (the only surfaces with plugin attribution). On `/artifacts`, only `chat`, `claude_code`, `cowork`, and `chat_cowork_unified` occur (the surfaces that create artifacts). `/apps/chat/projects` does not support the product dimension, so a `product` entry in `group_by[]` or `filter[]` there is rejected. Present only when the request grouped by `product`.

  - `rbac_group_id: optional string or null`

    Tagged RBAC group identifier (`rbac_group_...`), matching the spend-limits API spelling. Present only when the request grouped by `rbac_group_id`.

  - `rbac_group_name: optional string or null`

    Resolved RBAC group display name, alongside `rbac_group_id` when name resolution is available. Null if the group has been deleted or its name could not be resolved; `rbac_group_id` remains the stable key.

  - `user_id: optional string or null`

    Tagged user identifier (e.g. `user_...`). Present only when the request grouped by `user_id`.
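
The monetary fields are decimal strings in minor units, and only some fields can be added across days. A minimal sketch of both rules, assuming daily rows parsed into plain `dict` objects: the helper names and sample values are hypothetical, and skipping null days when summing is an assumption rather than documented rollup behavior.

```python
from decimal import Decimal
from typing import Any, Iterable, Optional, Union

# Fields described above as addable across days.
ADDITIVE_FIELDS = {"attributed_list_price", "estimated_overage_spend", "invocation_count"}


def cents_to_dollars(amount: Optional[Union[str, Decimal]]) -> Optional[Decimal]:
    """Hypothetical helper: shift a USD cent amount two decimal places."""
    if amount is None:
        return None
    return Decimal(amount).scaleb(-2)


def sum_across_days(rows: Iterable[dict[str, Any]], field: str) -> Optional[Decimal]:
    """Hypothetical helper: sum an additive field, refusing distinct counts."""
    if field not in ADDITIVE_FIELDS:
        raise ValueError(f"{field} is not additive across days")
    # Assumption: null days are skipped, and an all-null range stays null.
    values = [Decimal(row[field]) for row in rows if row[field] is not None]
    return sum(values, Decimal(0)) if values else None


# Made-up daily rows for one skill.
days = [
    {"estimated_overage_spend": "1250", "invocation_count": 8, "distinct_user_count": 3},
    {"estimated_overage_spend": "37.5", "invocation_count": 2, "distinct_user_count": 2},
]

print(cents_to_dollars("1250"))  # 12.50
print(cents_to_dollars(sum_across_days(days, "estimated_overage_spend")))  # 12.875
```

`Decimal` keeps fractional cents exact. For `distinct_user_count` over a window, use date-range mode, which recomputes the distinct count instead of summing days.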

### Beta Analytics Skill Chat Cowork Unified Chat Metrics

- `BetaAnalyticsSkillChatCoworkUnifiedChatMetrics object`

  A skill's use in chat conversations recorded while members had Chat and Cowork unified turned on.

  - `distinct_conversation_skill_used_count: number or null`

    Same measure as `chat_metrics.distinct_conversation_skill_used_count`, for activity recorded while members had Chat and Cowork unified turned on. Approximate (typical error <2%) in date-range mode. Null on aggregated rows where a distinct count cannot be computed.

### Beta Analytics Skill Chat Cowork Unified Metrics

- `BetaAnalyticsSkillChatCoworkUnifiedMetrics object`

  A skill's use in Chat and Cowork unified on one day: `chat` holds its use in chat conversations and `sessions` its use in Cowork sessions.

  - `chat: BetaAnalyticsSkillChatCoworkUnifiedChatMetrics`

    A skill's use in chat conversations recorded while members had Chat and Cowork unified turned on.

    - `distinct_conversation_skill_used_count: number or null`

      Same measure as `chat_metrics.distinct_conversation_skill_used_count`, for activity recorded while members had Chat and Cowork unified turned on. Approximate (typical error <2%) in date-range mode. Null on aggregated rows where a distinct count cannot be computed.

  - `sessions: BetaAnalyticsSkillChatCoworkUnifiedSessionsMetrics`

    A skill's use in Cowork sessions recorded while members had Chat and Cowork unified turned on.

    - `distinct_session_skill_used_count: number or null`

      Same measure as `cowork_metrics.distinct_session_skill_used_count`, for activity recorded while members had Chat and Cowork unified turned on. Approximate (typical error <2%) in date-range mode. Null on aggregated rows where a distinct count cannot be computed.

### Beta Analytics Skill Chat Cowork Unified Sessions Metrics

- `BetaAnalyticsSkillChatCoworkUnifiedSessionsMetrics object`

  A skill's use in Cowork sessions recorded while members had Chat and Cowork unified turned on.

  - `distinct_session_skill_used_count: number or null`

    Same measure as `cowork_metrics.distinct_session_skill_used_count`, for activity recorded while members had Chat and Cowork unified turned on. Approximate (typical error <2%) in date-range mode. Null on aggregated rows where a distinct count cannot be computed.

### Beta Analytics Skill Chat Metrics

- `BetaAnalyticsSkillChatMetrics object`

  Claude.ai activity metrics for a single skill on a given day.

  - `distinct_conversation_skill_used_count: number or null`

    Number of distinct conversations in which the skill was used. A skill counts as used only when it is explicitly activated — the model (or the user, via the skill's slash command) invokes it, reading its instructions into context as part of that activation. Skills that are merely installed or listed as available, or whose content reaches the context without an activation (preloaded, hook-injected, or read as a plain file), are not counted. Approximate (typical error <2%) in date-range mode. Null on aggregated rows where a distinct count cannot be computed.

### Beta Analytics Skill Claude Code Metrics

- `BetaAnalyticsSkillClaudeCodeMetrics object`

  Claude Code activity metrics for a single skill on a given day.

  - `distinct_session_skill_used_count: number or null`

    Number of distinct Claude Code sessions in which the skill was used. A skill counts as used only when it is explicitly activated — the model (or the user, via the skill's slash command) invokes it, reading its instructions into context as part of that activation. Skills that are merely installed or listed as available, or whose content reaches the context without an activation (preloaded, hook-injected, or read as a plain file), are not counted. Approximate (typical error <2%) in date-range mode. Null on aggregated rows where a distinct count cannot be computed.

### Beta Analytics Skill Cowork Metrics

- `BetaAnalyticsSkillCoworkMetrics object`

  Cowork activity metrics for a single skill on a given day.

  - `distinct_session_skill_used_count: number or null`

    Number of distinct Cowork sessions in which the skill was used. A skill counts as used only when it is explicitly activated — the model (or the user, via the skill's slash command) invokes it, reading its instructions into context as part of that activation. Skills that are merely installed or listed as available, or whose content reaches the context without an activation (preloaded, hook-injected, or read as a plain file), are not counted. Approximate (typical error <2%) in date-range mode. Null on aggregated rows where a distinct count cannot be computed.

### Beta Analytics Skill Group By

- `BetaAnalyticsSkillGroupBy = "product" or "rbac_group_id" or "user_id"`

  A dimension to group skill activity by.

  - `"product"`

  - `"rbac_group_id"`

  - `"user_id"`
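
These dimensions are passed through the `group_by[]` query parameter. A minimal sketch of building such a query string, assuming the parameter is repeated once per value and that dates use `YYYY-MM-DD`; the helper name and sample values are hypothetical.

```python
from typing import Sequence
from urllib.parse import urlencode

SKILL_GROUP_BY = {"product", "rbac_group_id", "user_id"}


def skill_query(
    starting_date: str,
    ending_date: str,
    group_by: Sequence[str] = (),
    filters: Sequence[str] = (),
) -> str:
    """Hypothetical helper: encode a date-range skill activity query."""
    unknown = set(group_by) - SKILL_GROUP_BY
    if unknown:
        raise ValueError(f"unsupported group_by dimensions: {sorted(unknown)}")
    # Assumption: dates are YYYY-MM-DD and array parameters repeat per value.
    params = [("starting_date", starting_date), ("ending_date", ending_date)]
    params += [("group_by[]", dimension) for dimension in group_by]
    params += [("filter[]", entry) for entry in filters]
    return urlencode(params)


query = skill_query(
    "2026-01-01",
    "2026-01-15",
    group_by=["product", "user_id"],
    filters=["share_status:organization"],
)
print(query)
```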

### Beta Analytics Skill Office Metrics

- `BetaAnalyticsSkillOfficeMetrics object`

  Office Agent activity metrics for a single skill on a given day, broken out by Office product.

  - `excel: BetaAnalyticsSkillOfficeProductMetrics`

    Office Agent activity metrics for a single skill on a given day within one Office product.

    - `distinct_session_skill_used_count: number or null`

      Number of distinct Office Agent sessions in which the skill was used. A skill counts as used only when it is explicitly activated — the model (or the user, via the skill's slash command) invokes it, reading its instructions into context as part of that activation. Skills that are merely installed or listed as available, or whose content reaches the context without an activation (preloaded, hook-injected, or read as a plain file), are not counted. Approximate (typical error <2%) in date-range mode. Null on aggregated rows where a distinct count cannot be computed.

  - `outlook: BetaAnalyticsSkillOfficeProductMetrics`

    Office Agent activity metrics for a single skill on a given day within one Office product.

  - `powerpoint: BetaAnalyticsSkillOfficeProductMetrics`

    Office Agent activity metrics for a single skill on a given day within one Office product.

  - `word: BetaAnalyticsSkillOfficeProductMetrics`

    Office Agent activity metrics for a single skill on a given day within one Office product.
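
All four products share one shape, so the object can be flattened into a product-to-count mapping. A minimal sketch, assuming the object is parsed into a plain `dict`; the helper name and sample values are hypothetical.

```python
from typing import Any, Optional

OFFICE_PRODUCTS = ("excel", "outlook", "powerpoint", "word")


def sessions_by_product(office_metrics: dict[str, Any]) -> dict[str, Optional[int]]:
    """Hypothetical helper: map each Office product to its session count."""
    # None is preserved: it means "could not be computed", not zero sessions.
    return {
        product: office_metrics[product]["distinct_session_skill_used_count"]
        for product in OFFICE_PRODUCTS
    }


# Made-up sample object.
metrics = {
    "excel": {"distinct_session_skill_used_count": 12},
    "outlook": {"distinct_session_skill_used_count": 0},
    "powerpoint": {"distinct_session_skill_used_count": None},
    "word": {"distinct_session_skill_used_count": 5},
}

print(sessions_by_product(metrics))
```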

### Beta Analytics Skill Office Product Metrics

- `BetaAnalyticsSkillOfficeProductMetrics object`

  Office Agent activity metrics for a single skill on a given day within one Office product.

  - `distinct_session_skill_used_count: number or null`

    Number of distinct Office Agent sessions in which the skill was used. A skill counts as used only when it is explicitly activated — the model (or the user, via the skill's slash command) invokes it, reading its instructions into context as part of that activation. Skills that are merely installed or listed as available, or whose content reaches the context without an activation (preloaded, hook-injected, or read as a plain file), are not counted. Approximate (typical error <2%) in date-range mode. Null on aggregated rows where a distinct count cannot be computed.

### Beta Analytics Speed

- `BetaAnalyticsSpeed = "fast" or "standard"`

  - `"fast"`

  - `"standard"`

### Beta Analytics Time Bucket Width

- `BetaAnalyticsTimeBucketWidth = "1d" or "1h" or "1m"`

  - `"1d"`

  - `"1h"`

  - `"1m"`
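
The width determines how many buckets a time range spans. A minimal sketch, assuming `1d`, `1h`, and `1m` mean one day, one hour, and one minute, and that the range starts on a bucket boundary; the helper name is hypothetical.

```python
from datetime import datetime, timedelta, timezone

# Assumption: "1m" is one minute, not one month.
BUCKET_WIDTHS = {
    "1d": timedelta(days=1),
    "1h": timedelta(hours=1),
    "1m": timedelta(minutes=1),
}


def bucket_count(start: datetime, end: datetime, width: str) -> int:
    """Hypothetical helper: buckets needed to cover [start, end)."""
    # Ceiling division, so a partial final bucket still counts.
    return -((start - end) // BUCKET_WIDTHS[width])


start = datetime(2026, 1, 15, tzinfo=timezone.utc)
end = start + timedelta(days=7)

print(bucket_count(start, end, "1d"))  # 7
print(bucket_count(start, end, "1h"))  # 168
```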

### Beta Analytics Token Type

- `BetaAnalyticsTokenType = "cache_creation.ephemeral_1h_input_tokens" or "cache_creation.ephemeral_5m_input_tokens" or "cache_read_input_tokens" or 2 more`

  - `"cache_creation.ephemeral_1h_input_tokens"`

  - `"cache_creation.ephemeral_5m_input_tokens"`

  - `"cache_read_input_tokens"`

  - `"output_tokens"`

  - `"uncached_input_tokens"`
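
These values match the token field names on `BetaAnalyticsUsageBucketedResult`, with a dot for the nested `cache_creation` fields. A minimal sketch of resolving them against a usage row, assuming the four input types do not overlap and can be summed; the helper names and sample values are hypothetical.

```python
from typing import Any

INPUT_TOKEN_TYPES = (
    "cache_creation.ephemeral_1h_input_tokens",
    "cache_creation.ephemeral_5m_input_tokens",
    "cache_read_input_tokens",
    "uncached_input_tokens",
)


def tokens_for(row: dict[str, Any], token_type: str) -> int:
    """Hypothetical helper: treat the token type as a dotted field path."""
    value: Any = row
    for key in token_type.split("."):
        value = value[key]
    return value


def total_input_tokens(row: dict[str, Any]) -> int:
    """Hypothetical helper. Assumption: the input types are disjoint."""
    return sum(tokens_for(row, token_type) for token_type in INPUT_TOKEN_TYPES)


# Made-up usage row.
usage = {
    "cache_creation": {"ephemeral_1h_input_tokens": 100, "ephemeral_5m_input_tokens": 400},
    "cache_read_input_tokens": 3000,
    "uncached_input_tokens": 1500,
    "output_tokens": 800,
}

print(total_input_tokens(usage))  # 5000
```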

### Beta Analytics Tool Action Counts

- `BetaAnalyticsToolActionCounts object`

  Accepted/rejected counts for a single Claude Code tool type.

  - `accepted_count: number`

    Number of tool proposals accepted.

  - `rejected_count: number`

    Number of tool proposals rejected.

### Beta Analytics Tool Actions

- `BetaAnalyticsToolActions object`

  Per-tool accepted/rejected counts for Claude Code file modification tools.

  - `edit_tool: BetaAnalyticsToolActionCounts`

    Accepted/rejected counts for a single Claude Code tool type.

    - `accepted_count: number`

      Number of tool proposals accepted.

    - `rejected_count: number`

      Number of tool proposals rejected.

  - `multi_edit_tool: BetaAnalyticsToolActionCounts`

    Accepted/rejected counts for a single Claude Code tool type.

  - `notebook_edit_tool: BetaAnalyticsToolActionCounts`

    Accepted/rejected counts for a single Claude Code tool type.

  - `write_tool: BetaAnalyticsToolActionCounts`

    Accepted/rejected counts for a single Claude Code tool type.
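
One way to use these counts is to derive an acceptance rate. The API does not return this figure; the sketch below assumes it is defined as accepted / (accepted + rejected), and the helper name and sample values are hypothetical.

```python
from typing import Iterable, Optional


def acceptance_rate(counts: Iterable[dict[str, int]]) -> Optional[float]:
    """Hypothetical metric: accepted / (accepted + rejected), pooled."""
    accepted = rejected = 0
    for entry in counts:
        accepted += entry["accepted_count"]
        rejected += entry["rejected_count"]
    total = accepted + rejected
    # No proposals means the rate is undefined, not zero.
    return accepted / total if total else None


# Made-up BetaAnalyticsToolActions object.
tool_actions = {
    "edit_tool": {"accepted_count": 45, "rejected_count": 5},
    "multi_edit_tool": {"accepted_count": 12, "rejected_count": 8},
    "notebook_edit_tool": {"accepted_count": 0, "rejected_count": 0},
    "write_tool": {"accepted_count": 18, "rejected_count": 12},
}

print(acceptance_rate([tool_actions["edit_tool"]]))  # 0.9
print(acceptance_rate(tool_actions.values()))  # 0.75
```

Pooling the counts before dividing weights each tool by its volume, which averaging per-tool rates would not do.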

### Beta Analytics Usage Bucketed Result

- `BetaAnalyticsUsageBucketedResult object`

  - `cache_creation: BetaCacheCreation`

    The number of input tokens for cache creation.

    - `ephemeral_1h_input_tokens: number`

      The number of input tokens used to create the 1-hour cache entry.

      default: 0, minimum: 0

    - `ephemeral_5m_input_tokens: number`

      The number of input tokens used to create the 5-minute cache entry.

      default: 0, minimum: 0

  - `cache_read_input_tokens: number`

    The number of input tokens read from the cache.

  - `claude_tag_category: BetaAnalyticsClaudeTagCategory or null`

    Claude Tag (Claude in Slack) spend category: `engaged` (a person addressed Claude in a channel or thread), `proactive` (Claude responded without being addressed), `scheduled` (a scheduled routine ran), `monitoring` (Claude watching a channel it was asked to monitor), or `dm` (direct messages with Claude). Populated only when `claude_tag_category` is in `group_by[]`; null for usage that is not Claude Tag. New categories may be added over time.

    - `"dm"`

    - `"engaged"`

    - `"monitoring"`

    - `"proactive"`

    - `"scheduled"`

  - `claude_tag_user_id: string or null`

    Slack user ID (for example `U0123ABCDEF`) of the member the Claude Tag (Claude in Slack) usage is attributed to, not a claude.ai user ID. Populated only when `claude_tag_user_id` is in `group_by[]`; null for usage that is not Claude Tag and for Claude Tag usage that is not attributed to a single user (for example `monitoring`, and `proactive` usage Claude initiated), so per-user rows can sum to less than the Claude Tag total. Cannot be combined with `group_by[]=rbac_group_id` or the `rbac_group_ids[]` filter.

  - `context_window: BetaAnalyticsContextWindow or null`

    Context-window pricing tier of the usage or cost. Null unless `context_window` is in `group_by[]`; it can also be null on grouped rows with no context-window tier, such as code execution.

    - `"0-200k"`

    - `"200k-1M"`

  - `inference_geo: "global" or "us" or null`

    Inference region of the usage or cost. Null unless `inference_geo` is in `group_by[]`; it can also be null on grouped rows where the region is not set (the rows that `inference_geos[]=not_available` matches).

    - `"global"`

    - `"us"`

  - `model: string or null`

    Model that produced the usage or cost, as a model name in the form the `models[]` filter accepts (for example, `claude-opus-5-5`). Null unless `model` is in `group_by[]`; it can also be null on grouped rows whose usage or cost is not attributed to a specific model, such as code execution or some flat fees.

  - `output_tokens: number`

    The number of output tokens generated.

  - `product: string or null`

    Product surface that produced the usage or cost. Null unless `product` is in `group_by[]`; it can also be null on grouped rows whose usage cannot be attributed to a known surface. Values include `chat`, `claude_code`, `cowork`, `office_agent`, `claude_in_chrome`, `claude_design`, `claude-tag`, `chat_cowork_unified`, `claude_meetings`, `science`, and `cc_security_autopatch`. Some unattributed usage is reported as `other`.

    `claude-tag` is Claude Tag, the Claude product in Slack. `chat_cowork_unified` is Chat and Cowork unified, Cowork's features inside claude.ai chat: chat and Cowork usage by a member who has it turned on is reported under this value instead of `chat` or `cowork`. It is accepted as a filter only where Chat and Cowork unified is available.

    `claude_meetings` is work that Claude Meetings runs for the organization rather than for a user account. Some of that work is reported under `claude_code` instead, including work from before the organization's reports began to show `claude_meetings`. Other Claude Meetings usage, such as Claude using a member's connectors in a meeting, is reported as a member's own usage and not under `claude_meetings`.

    `science` is Claude Science. Use of the Claude Science plugin in chat and Cowork can be reported under `chat`, `cowork`, or `chat_cowork_unified` instead. `cc_security_autopatch` is work that Claude Security runs for the organization.

  - `rbac_group_id: string or null`

    RBAC group (team) the usage is attributed to, in the public tagged `rbac_group_...` spelling. The activity resources use the same spelling for this key, so a team has one ID across resources and the value round-trips as an `rbac_group_ids[]` filter value. Populated only when `rbac_group_id` is in `group_by[]`. Attribution uses any-membership semantics: a user in several groups contributes their full usage to each of those groups' rows, so the named-group rows overlap and their sum can exceed the organization total. A null value marks the single unassigned row: users in no group on that (UTC) day. For the true organization total, run the same query without `group_by[]`.

  - `requests: number or null`

    Number of API requests in this row's scope. For sandbox or code-execution events, this counts execution spans rather than HTTP requests (these rows have `product: null`).

  - `server_tool_use: BetaAnalyticsServerToolUse`

    Server-side tool usage metrics.

    - `web_search_requests: number`

      The number of web search requests made.

  - `slack_channel_id: string or null`

    Slack channel the usage originated from. Populated only when `slack_channel_id` is in `group_by[]`; null for usage outside Slack, for some Claude Tag usage that has no channel recorded, and for usage recorded before channel attribution was enabled.

  - `speed: "fast" or "standard" or null`

    Inference speed mode of the usage or cost: `fast` or `standard`. Null unless `speed` is in `group_by[]`.

    - `"fast"`

    - `"standard"`

  - `uncached_input_tokens: number`

    The number of uncached input tokens processed.
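
The any-membership rule on `rbac_group_id` can be sketched with a small local simulation. The users, group IDs, token counts, and the `group_rows` helper are hypothetical; the sketch only models the attribution rule described above and is not the service's implementation.

```python
from collections import defaultdict

# Hypothetical output tokens and group memberships for one UTC day.
usage = {"user_a": 100, "user_b": 40, "user_c": 10}
memberships = {
    "user_a": ["rbac_group_x", "rbac_group_y"],
    "user_b": ["rbac_group_x"],
    "user_c": [],
}


def group_rows(usage, memberships):
    """Hypothetical helper: model rows for group_by[]=rbac_group_id."""
    totals = defaultdict(int)
    for user, tokens in usage.items():
        # Full usage goes to every group; users in no group share the null row.
        for group in memberships.get(user) or [None]:
            totals[group] += tokens
    return [{"rbac_group_id": g, "output_tokens": t} for g, t in totals.items()]


rows = group_rows(usage, memberships)
named_sum = sum(r["output_tokens"] for r in rows if r["rbac_group_id"] is not None)
org_total = sum(usage.values())  # What an ungrouped query would report.

print(named_sum, org_total)  # prints: 240 150
```

`user_a` is counted in both named groups, so adding up the group rows overstates the total.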

### Beta Analytics Usage Cost Inference Geo

- `BetaAnalyticsUsageCostInferenceGeo = "global" or "us"`

  - `"global"`

  - `"us"`
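
A minimal sketch of turning a row's `inference_geo` back into a filter, for rows from a query grouped by `inference_geo`. The null case maps to `inference_geos[]=not_available` as described on the field; `global` and `us` are also `BetaAnalyticsInferenceGeoFilter` values and pass through unchanged, and `geo_filter` is a hypothetical helper.

```python
from urllib.parse import urlencode


def geo_filter(row_geo):
    """Hypothetical helper: filter string for a row grouped by inference_geo."""
    # A null region on a grouped row corresponds to "not_available".
    # Non-null values ("global", "us") are also filter values.
    value = "not_available" if row_geo is None else row_geo
    # safe="[]" leaves the brackets unescaped for readability.
    return urlencode([("inference_geos[]", value)], safe="[]")


filters = [geo_filter(geo) for geo in ("global", "us", None)]
print(filters[2])  # prints: inference_geos[]=not_available
```

This mapping does not apply when `inference_geo` is absent from `group_by[]`, because the field is then null on every row.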

### Beta Analytics Usage Cost Product Filter

- `BetaAnalyticsUsageCostProductFilter = "chat" or "chat_cowork_unified" or "claude_code" or 11 more`

  Publicly documented product surfaces. `claude_tag` is Claude Tag, the Claude product in Slack.

  `chat_cowork_unified` is Chat and Cowork unified (Cowork's features inside claude.ai chat): chat and Cowork usage by a member who has it turned on is reported under this value instead of `chat` or `cowork`. The value is accepted as a filter only where Chat and Cowork unified is available.

  `claude_meetings` is work that Claude Meetings runs for the organization rather than for a user account. Some of that work is reported under `claude_code` instead, including work from before the organization's reports began to show `claude_meetings`. Other Claude Meetings usage, such as Claude using a member's connectors in a meeting, is reported as the member's own usage and not under `claude_meetings`.

  `science` is Claude Science. Use of the Claude Science plugin in chat and Cowork can be reported under `chat`, `cowork`, or `chat_cowork_unified` instead.

  - `"chat"`

  - `"chat_cowork_unified"`

  - `"claude_code"`

  - `"claude_console"`

  - `"claude_design"`

  - `"claude_in_chrome"`

  - `"claude_meetings"`

  - `"claude_tag"`

  - `"cowork"`

  - `"managed_agents_api"`

  - `"message_batches_api"`

  - `"messages_api"`

  - `"office_agent"`

  - `"science"`
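
A row's `product` value is not always one of these filter values: rows in the Claude Enterprise reports spell Claude Tag as `claude-tag` while this type lists `claude_tag`, and row values such as `other` and `cc_security_autopatch` are not listed here. A minimal sketch of converting one to the other; `to_product_filter` is a hypothetical helper.

```python
# Values of BetaAnalyticsUsageCostProductFilter, as listed above.
PRODUCT_FILTERS = {
    "chat", "chat_cowork_unified", "claude_code", "claude_console",
    "claude_design", "claude_in_chrome", "claude_meetings", "claude_tag",
    "cowork", "managed_agents_api", "message_batches_api", "messages_api",
    "office_agent", "science",
}

# The row spelling and the filter spelling both name Claude Tag.
ROW_TO_FILTER = {"claude-tag": "claude_tag"}


def to_product_filter(row_product):
    """Hypothetical helper: filter value for a row's product, or None if unlisted."""
    candidate = ROW_TO_FILTER.get(row_product, row_product)
    return candidate if candidate in PRODUCT_FILTERS else None


print(to_product_filter("claude-tag"))  # prints: claude_tag
print(to_product_filter("other"))       # prints: None
```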

### Beta Analytics Usage Cost Sort Order

- `BetaAnalyticsUsageCostSortOrder = "asc" or "desc"`

  - `"asc"`

  - `"desc"`

### Beta Analytics Usage Report Time Bucket

- `BetaAnalyticsUsageReportTimeBucket object`

  - `ending_at: string`

    End of the time bucket (exclusive) in RFC 3339 format.

    format: date-time

  - `results: array of BetaAnalyticsUsageBucketedResult`

    Rows for this time bucket. Empty when the bucket has no data; otherwise a single combined row when `group_by[]` is omitted, or one row per group (subject to the per-bucket group cap described on the `group_by[]` parameter).

    - `cache_creation: BetaCacheCreation`

      Input tokens used for cache creation, broken down by cache entry lifetime.

      - `ephemeral_1h_input_tokens: number`

        The number of input tokens used to create the 1-hour cache entry.

        default: 0, minimum: 0

      - `ephemeral_5m_input_tokens: number`

        The number of input tokens used to create the 5-minute cache entry.

        default: 0, minimum: 0

    - `cache_read_input_tokens: number`

      The number of input tokens read from the cache.

    - `claude_tag_category: BetaAnalyticsClaudeTagCategory or null`

      Claude Tag (Claude in Slack) spend category: `engaged` (a person addressed Claude in a channel or thread), `proactive` (Claude responded without being addressed), `scheduled` (a scheduled routine ran), `monitoring` (Claude watched a channel it was asked to monitor), or `dm` (direct messages with Claude). Populated only when `claude_tag_category` is in `group_by[]`; null for usage that is not Claude Tag. New categories may be added over time.

      - `"dm"`

      - `"engaged"`

      - `"monitoring"`

      - `"proactive"`

      - `"scheduled"`

    - `claude_tag_user_id: string or null`

      Slack user ID (for example, `U0123ABCDEF`), not a claude.ai user ID, of the member the Claude Tag (Claude in Slack) usage is attributed to. Populated only when `claude_tag_user_id` is in `group_by[]`. Null for usage that is not Claude Tag and for Claude Tag usage that is not attributed to a single user (for example, `monitoring` usage and `proactive` usage that Claude initiated), so per-user rows can sum to less than the Claude Tag total. Cannot be combined with `group_by[]=rbac_group_id` or the `rbac_group_ids[]` filter.

    - `context_window: BetaAnalyticsContextWindow or null`

      Context-window pricing tier of the usage or cost. Null unless `context_window` is in `group_by[]`; it can also be null on grouped rows with no context-window tier, such as code execution.

      - `"0-200k"`

      - `"200k-1M"`

    - `inference_geo: "global" or "us" or null`

      Inference region of the usage or cost. Null unless `inference_geo` is in `group_by[]`; it can also be null on grouped rows where the region is not set (the rows that `inference_geos[]=not_available` matches).

      - `"global"`

      - `"us"`

    - `model: string or null`

      Model that produced the usage or cost, as a model name in the form the `models[]` filter accepts (for example, `claude-opus-5-5`). Null unless `model` is in `group_by[]`; it can also be null on grouped rows whose usage or cost is not attributed to a specific model, such as code execution or some flat fees.

    - `output_tokens: number`

      The number of output tokens generated.

    - `product: string or null`

      Product surface that produced the usage or cost. Null unless `product` is in `group_by[]`; it can also be null on grouped rows whose usage cannot be attributed to a known surface. Values include `chat`, `claude_code`, `cowork`, `office_agent`, `claude_in_chrome`, `claude_design`, `claude-tag`, `chat_cowork_unified`, `claude_meetings`, `science`, and `cc_security_autopatch`. Some unattributed usage is reported as `other`.

      `claude-tag` is Claude Tag, the Claude product in Slack.

      `chat_cowork_unified` is Chat and Cowork unified (Cowork's features inside claude.ai chat): chat and Cowork usage by a member who has it turned on is reported under this value instead of `chat` or `cowork`. The value is accepted as a filter only where Chat and Cowork unified is available.

      `claude_meetings` is work that Claude Meetings runs for the organization rather than for a user account. Some of that work is reported under `claude_code` instead, including work from before the organization's reports began to show `claude_meetings`. Other Claude Meetings usage, such as Claude using a member's connectors in a meeting, is reported as the member's own usage and not under `claude_meetings`.

      `science` is Claude Science. Use of the Claude Science plugin in chat and Cowork can be reported under `chat`, `cowork`, or `chat_cowork_unified` instead.

      `cc_security_autopatch` is work that Claude Security runs for the organization.

    - `rbac_group_id: string or null`

      RBAC group (team) the usage is attributed to, in the public tagged `rbac_group_...` spelling. The activity resources use the same spelling for this key, so a team has one ID across resources and the value round-trips as an `rbac_group_ids[]` filter value. Populated only when `rbac_group_id` is in `group_by[]`. Attribution uses any-membership semantics: a user in several groups contributes their full usage to each of those groups' rows, so the named-group rows overlap and their sum can exceed the organization total. A null value marks the single unassigned row: users in no group on that (UTC) day. For the true organization total, run the same query without `group_by[]`.

    - `requests: number or null`

      Number of API requests in this row's scope. For sandbox or code-execution events, this counts execution spans rather than HTTP requests (these rows have `product: null`).

    - `server_tool_use: BetaAnalyticsServerToolUse`

      Server-side tool usage metrics.

      - `web_search_requests: number`

        The number of web search requests made.

    - `slack_channel_id: string or null`

      Slack channel the usage originated from. Populated only when `slack_channel_id` is in `group_by[]`; null for usage outside Slack, for some Claude Tag usage that has no channel recorded, and for usage recorded before channel attribution was enabled.

    - `speed: "fast" or "standard" or null`

      Inference speed mode of the usage or cost: `fast` or `standard`. Null unless `speed` is in `group_by[]`.

      - `"fast"`

      - `"standard"`

    - `uncached_input_tokens: number`

      The number of uncached input tokens processed.

  - `starting_at: string`

    Start of the time bucket (inclusive) in RFC 3339 format.

    format: date-time
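
A minimal sketch of reading these buckets: `starting_at` is inclusive, `ending_at` is exclusive, and `results` can be empty. The bucket data and all helper names are hypothetical, the rows are trimmed to input-token fields, and treating the four input-token counts as non-overlapping is an assumption.

```python
from datetime import datetime

# Hypothetical buckets, trimmed to the fields used here.
buckets = [
    {
        "starting_at": "2026-01-01T00:00:00Z",
        "ending_at": "2026-01-02T00:00:00Z",
        "results": [{
            "uncached_input_tokens": 200,
            "cache_read_input_tokens": 600,
            "cache_creation": {
                "ephemeral_1h_input_tokens": 50,
                "ephemeral_5m_input_tokens": 150,
            },
        }],
    },
    {
        "starting_at": "2026-01-02T00:00:00Z",
        "ending_at": "2026-01-03T00:00:00Z",
        "results": [],  # No data in this bucket.
    },
]


def parse(ts):
    # Older Python versions reject a trailing "Z", so use an explicit offset.
    return datetime.fromisoformat(ts.replace("Z", "+00:00"))


def contains(bucket, ts):
    # Half-open interval: start inclusive, end exclusive.
    return parse(bucket["starting_at"]) <= parse(ts) < parse(bucket["ending_at"])


def input_tokens(row):
    # Assumption: these four counts do not overlap.
    created = row["cache_creation"]
    return (row["uncached_input_tokens"] + row["cache_read_input_tokens"]
            + created["ephemeral_1h_input_tokens"]
            + created["ephemeral_5m_input_tokens"])


def cache_read_share(bucket):
    # Fraction of input tokens read from the cache; None if there were none.
    total = sum(input_tokens(r) for r in bucket["results"])
    if total == 0:
        return None
    return sum(r["cache_read_input_tokens"] for r in bucket["results"]) / total


shares = [cache_read_share(b) for b in buckets]
at_midnight = [contains(b, "2026-01-02T00:00:00Z") for b in buckets]
print(shares, at_midnight)  # prints: [0.6, None] [False, True]
```

Because the end is exclusive, a timestamp on a boundary belongs to exactly one bucket.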

### Beta Analytics Usage Users Item

- `BetaAnalyticsUsageUsersItem object`

  - `actor: BetaAnalyticsUserActor`

    The user this row's usage or cost is attributed to. Always a `user_actor`.

    - `BetaAnalyticsUserActor object`

      - `type: "user_actor"`

        Actor type. Always `"user_actor"`.

      - `deleted: boolean`

        True when the account has been deleted, or when the user is no longer a member of the organization or its associated organizations (for example, their membership was removed or they were deprovisioned via your identity provider). `email_address` and `name` follow the rules described on those fields. The `user_id` is still populated for reconciliation.

      - `email_address: string or null`

        The user's email address, including for most users who are no longer members of the organization or its associated organizations. Null when the account has been deleted and for system-minted service accounts, which have no person's mailbox behind them (check `name`). Can also be withheld (null) for a user who is no longer a member.

      - `name: string or null`

        The user's full name. Null when the user has not set a name. Returns `"Deleted User"` when the account itself has been deleted, or when the user is no longer a member of the organization or its associated organizations and the organization has chosen to hide the names of removed users. Otherwise, the name stays populated for removed users unless `email_address` is withheld, in which case the name is also null. Rows for system-minted service accounts show the service name (for example, `"Claude Security"`) or null.

      - `user_id: string`

        Tagged user ID.

  - `cache_creation: BetaCacheCreation`

    Input tokens used for cache creation, broken down by cache entry lifetime.

    - `ephemeral_1h_input_tokens: number`

      The number of input tokens used to create the 1-hour cache entry.

      default: 0, minimum: 0

    - `ephemeral_5m_input_tokens: number`

      The number of input tokens used to create the 5-minute cache entry.

      default: 0, minimum: 0

  - `cache_read_input_tokens: number`

    The number of input tokens read from the cache.

  - `claude_tag_category: BetaAnalyticsClaudeTagCategory or null`

    Claude Tag (Claude in Slack) spend category: `engaged` (a person addressed Claude in a channel or thread), `proactive` (Claude responded without being addressed), `scheduled` (a scheduled routine ran), `monitoring` (Claude watched a channel it was asked to monitor), or `dm` (direct messages with Claude). Populated only when `claude_tag_category` is in `group_by[]`; null for usage that is not Claude Tag. New categories may be added over time.

    - `"dm"`

    - `"engaged"`

    - `"monitoring"`

    - `"proactive"`

    - `"scheduled"`

  - `claude_tag_user_id: string or null`

    Slack user ID (for example, `U0123ABCDEF`), not a claude.ai user ID, of the member the Claude Tag (Claude in Slack) usage is attributed to. Populated only when `claude_tag_user_id` is in `group_by[]`. Null for usage that is not Claude Tag and for Claude Tag usage that is not attributed to a single user (for example, `monitoring` usage and `proactive` usage that Claude initiated), so per-user rows can sum to less than the Claude Tag total. Cannot be combined with `group_by[]=rbac_group_id` or the `rbac_group_ids[]` filter.

  - `context_window: BetaAnalyticsContextWindow or null`

    Context-window pricing tier of the usage or cost. Null unless `context_window` is in `group_by[]`; it can also be null on grouped rows with no context-window tier, such as code execution.

    - `"0-200k"`

    - `"200k-1M"`

  - `ending_at: string or null`

    End of the row's UTC time bucket (exclusive), as an RFC 3339 timestamp; equal to `starting_at` plus one `bucket_width`. Null unless `bucket_width` is set.

    format: date-time

  - `inference_geo: "global" or "us" or null`

    Inference region of the usage or cost. Null unless `inference_geo` is in `group_by[]`; it can also be null on grouped rows where the region is not set (the rows that `inference_geos[]=not_available` matches).

    - `"global"`

    - `"us"`

  - `model: string or null`

    Model that produced the usage or cost, as a model name in the form the `models[]` filter accepts (for example, `claude-opus-5-5`). Null unless `model` is in `group_by[]`; it can also be null on grouped rows whose usage or cost is not attributed to a specific model, such as code execution or some flat fees.

  - `output_tokens: number`

    The number of output tokens generated.

  - `product: string or null`

    Product surface that produced the usage or cost. Null unless `product` is in `group_by[]`; it can also be null on grouped rows whose usage cannot be attributed to a known surface. Values include `chat`, `claude_code`, `cowork`, `office_agent`, `claude_in_chrome`, `claude_design`, `claude-tag`, `chat_cowork_unified`, `claude_meetings`, `science`, and `cc_security_autopatch`. Some unattributed usage is reported as `other`.

    `claude-tag` is Claude Tag, the Claude product in Slack.

    `chat_cowork_unified` is Chat and Cowork unified (Cowork's features inside claude.ai chat): chat and Cowork usage by a member who has it turned on is reported under this value instead of `chat` or `cowork`. The value is accepted as a filter only where Chat and Cowork unified is available.

    `claude_meetings` is work that Claude Meetings runs for the organization rather than for a user account. Some of that work is reported under `claude_code` instead, including work from before the organization's reports began to show `claude_meetings`. Other Claude Meetings usage, such as Claude using a member's connectors in a meeting, is reported as the member's own usage and not under `claude_meetings`.

    `science` is Claude Science. Use of the Claude Science plugin in chat and Cowork can be reported under `chat`, `cowork`, or `chat_cowork_unified` instead.

    `cc_security_autopatch` is work that Claude Security runs for the organization.

  - `rbac_group_id: string or null`

    RBAC group (team) the usage is attributed to, in the public tagged `rbac_group_...` spelling. The activity resources use the same spelling for this key, so a team has one ID across resources and the value round-trips as an `rbac_group_ids[]` filter value. Populated only when `rbac_group_id` is in `group_by[]`. Attribution uses any-membership semantics: a user in several groups contributes their full usage to each of those groups' rows, so the named-group rows overlap and their sum can exceed the organization total. A null value marks the single unassigned row: users in no group on that (UTC) day. For the true organization total, run the same query without `group_by[]`.

  - `requests: number or null`

    Number of API requests in this row's scope. For sandbox or code-execution events, this counts execution spans rather than HTTP requests (these rows have `product: null`).

  - `server_tool_use: BetaAnalyticsServerToolUse`

    Server-side tool usage metrics.

    - `web_search_requests: number`

      The number of web search requests made.

  - `slack_channel_id: string or null`

    Slack channel the usage originated from. Populated only when `slack_channel_id` is in `group_by[]`; null for usage outside Slack, for some Claude Tag usage that has no channel recorded, and for usage recorded before channel attribution was enabled.

  - `speed: "fast" or "standard" or null`

    Inference speed mode of the usage or cost: `fast` or `standard`. Null unless `speed` is in `group_by[]`.

    - `"fast"`

    - `"standard"`

  - `starting_at: string or null`

    Start of the row's UTC time bucket (inclusive), as an RFC 3339 timestamp. Null unless `bucket_width` is set; without `bucket_width`, each row aggregates the requested range with `starting_at` and `ending_at` each rounded down to the hour.

    format: date-time

  - `total_tokens: number`

    Total token count across all token types. This is the value the default `order_by` (`total_tokens`) sorts on.

  - `uncached_input_tokens: number`

    The number of uncached input tokens processed.
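
Since `name` and `email_address` can be null and `name` can be replaced with `"Deleted User"`, `user_id` is the field to reconcile on. A minimal sketch of rolling bucketed rows up per user and ranking them by `total_tokens`, assuming the rows do not overlap (so not grouped by `rbac_group_id`). The rows, the fallback order for labels, and the `rank_users` helper are hypothetical.

```python
# Hypothetical rows, trimmed to the fields used here (one row per user per bucket).
rows = [
    {"actor": {"user_id": "user_a", "name": "Example Name",
               "email_address": "a@example.com"}, "total_tokens": 500},
    {"actor": {"user_id": "user_a", "name": "Example Name",
               "email_address": "a@example.com"}, "total_tokens": 300},
    {"actor": {"user_id": "user_b", "name": "Deleted User",
               "email_address": None}, "total_tokens": 900},
    {"actor": {"user_id": "user_c", "name": None,
               "email_address": "c@example.com"}, "total_tokens": 100},
]


def rank_users(rows):
    """Hypothetical helper: (user_id, label, tokens) tuples, largest first."""
    totals, labels = {}, {}
    for row in rows:
        actor = row["actor"]
        user_id = actor["user_id"]  # Populated even for deleted accounts.
        totals[user_id] = totals.get(user_id, 0) + row["total_tokens"]
        # Assumed display fallback: name, then email, then the tagged ID.
        labels[user_id] = actor["name"] or actor["email_address"] or user_id
    ranked = sorted(totals.items(), key=lambda item: item[1], reverse=True)
    return [(user_id, labels[user_id], total) for user_id, total in ranked]


ranking = rank_users(rows)
print(ranking[0])  # prints: ('user_b', 'Deleted User', 900)
```

Keying on `name` instead would merge every deleted account into one `"Deleted User"` entry.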

### Beta Analytics User

- `BetaAnalyticsUser object`

  A user in the organization, identified by tagged ID and email address.

  - `type: "user"`

    Object type. Always `user`.

    default: user

  - `id: string`

    Tagged user identifier (for example, `user_...`).

  - `email_address: string`

    Email address of the user.

### Beta Analytics User Activity
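
The fields listed below mix counts that can be summed across days (a creation belongs to exactly one day) with distinct counts that cannot, because the same conversation can appear on several days. A minimal sketch of combining per-day rows under that distinction; the rows and helper names are hypothetical, and treating `message_count` as additive is an assumption.

```python
# Hypothetical per-day rows for one user, trimmed to the fields used here.
days = [
    {"chat_metrics": {"message_count": 12, "distinct_projects_created_count": 1,
                      "distinct_conversation_count": 3},
     "claude_code_metrics": {"tool_actions": {
         "edit_tool": {"accepted_count": 8, "rejected_count": 2}}}},
    {"chat_metrics": {"message_count": 5, "distinct_projects_created_count": 0,
                      "distinct_conversation_count": 2},
     "claude_code_metrics": {"tool_actions": {
         "edit_tool": {"accepted_count": 7, "rejected_count": 3}}}},
]

# Assumption: message_count is a plain event count, so daily values add up.
ADDITIVE = {"message_count", "distinct_projects_created_count"}


def sum_chat_metric(days, field):
    """Hypothetical helper: sum a chat metric only if it is safe to add."""
    if field not in ADDITIVE:
        raise ValueError(f"{field} is not additive; use date-range mode")
    return sum(day["chat_metrics"][field] for day in days)


def acceptance_rate(days):
    """Hypothetical helper: accepted share of proposals across all listed tools."""
    counts = [c for day in days
              for c in day["claude_code_metrics"]["tool_actions"].values()]
    accepted = sum(c["accepted_count"] for c in counts)
    proposed = accepted + sum(c["rejected_count"] for c in counts)
    return accepted / proposed if proposed else None


messages = sum_chat_metric(days, "message_count")
rate = acceptance_rate(days)
print(messages, rate)  # prints: 17 0.75
```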

- `BetaAnalyticsUserActivity object`

  Per-user activity data for a given day.

  - `chat_metrics: BetaAnalyticsChatMetrics`

    Claude.ai activity metrics for a single user on a given day.

    - `connectors_used_count: number`

      Number of MCP connector invocations.

    - `distinct_artifacts_created_count: number`

      Number of distinct artifacts created. Exact in date-range mode: a creation belongs to exactly one day, so the per-day counts never overlap and their sum over the window is the exact count of distinct creations in it.

    - `distinct_connectors_used_count: number or null`

      Distinct claude.ai connectors this user used. Excludes calls whose connector could not be identified and all calls from organizations with zero data retention. Approximate (typical error <2%) in date-range mode. Null on aggregated rows where a distinct count cannot be computed.

    - `distinct_conversation_count: number or null`

      Number of distinct conversations the user participated in. Approximate (typical error <2%) in date-range mode. Null on aggregated rows where a distinct count cannot be computed.

    - `distinct_files_uploaded_count: number or null`

      Number of distinct files linked to the user. This includes files they upload and images Claude's tools return while it works, but usually not files Claude delivers to them in Chat. An image or PDF uploaded to a chat while code execution and file creation is on often counts as two files. Long text pasted into Chat usually counts as one file. Approximate (typical error <2%) in date-range mode. Null on aggregated rows where a distinct count cannot be computed.

    - `distinct_projects_created_count: number`

      Number of distinct projects created. Exact in date-range mode: a creation belongs to exactly one day, so the per-day counts never overlap and their sum over the window is the exact count of distinct creations in it.

    - `distinct_projects_used_count: number or null`

      Number of distinct projects used. Approximate (typical error <2%) in date-range mode. Null on aggregated rows where a distinct count cannot be computed.

    - `distinct_shared_artifacts_viewed_count: number or null`

      Number of distinct shared artifacts the user viewed. Approximate (typical error <2%) in date-range mode. Null on aggregated rows where a distinct count cannot be computed.

    - `distinct_skills_used_count: number or null`

      Number of distinct skills used. Approximate (typical error <2%) in date-range mode. Null on aggregated rows where a distinct count cannot be computed.

    - `message_count: number`

      Number of messages sent.

    - `shared_conversations_viewed_count: number`

      Number of times the user opened a shared conversation in a project.

    - `thinking_message_count: number`

      Number of messages that used extended thinking.

  - `claude_apps_tagged_request_count: number or null`

    Number of the user's requests to Claude models that ran under a tag, across all products. A request in a project counts if the project has a tag; any other request counts if its chat or session has one. A recent day's count can still grow. Null if tags are not available to the organization, the date range is longer than 31 days, rows are grouped, the request filters by `rbac_group_id` or `project_id`, or the counts cannot be read.

  - `claude_code_metrics: BetaAnalyticsClaudeCodeMetrics`

    Claude Code activity metrics for a single user on a given day.

    - `core_metrics: BetaAnalyticsCoreCodeMetrics`

      Core Claude Code activity metrics for a single user on a given day.

      - `artifacts_created_count: number`

        Number of artifacts created in Claude Code sessions: an artifact counts once, on the day a session first saves it. Counted from 2026-08-17; 0 on earlier days. Exact in date-range mode: a creation belongs to exactly one day, so the per-day counts never overlap and their sum over the window is the exact count of distinct creations in it.

      - `commit_count: number`

        Number of commits made via Claude Code.

      - `distinct_session_count: number or null`

        Number of distinct Claude Code sessions. On aggregated rows and in date-range mode, this is the sum of the per-day distinct counts. A session essentially never crosses a UTC day boundary, so in practice the sum is the true distinct count.

      - `lines_of_code: BetaAnalyticsLinesOfCode`

        Lines of code added and removed via Claude Code.

        - `added_count: number`

          Lines of code added.

        - `removed_count: number`

          Lines of code removed.

      - `pull_request_count: number`

        Number of pull requests created via Claude Code.

    - `tool_actions: BetaAnalyticsToolActions`

      Per-tool accepted/rejected counts for Claude Code file modification tools.

      - `edit_tool: BetaAnalyticsToolActionCounts`

        Accepted/rejected counts for the Edit tool.

        - `accepted_count: number`

          Number of tool proposals accepted.

        - `rejected_count: number`

          Number of tool proposals rejected.

      - `multi_edit_tool: BetaAnalyticsToolActionCounts`

        Accepted/rejected counts for the MultiEdit tool.

      - `notebook_edit_tool: BetaAnalyticsToolActionCounts`

        Accepted/rejected counts for the NotebookEdit tool.

      - `write_tool: BetaAnalyticsToolActionCounts`

        Accepted/rejected counts for the Write tool.

  - `connector_file_download_count: number or null`

    Number of completed connector file downloads by the user, into any product. File content that a connector takes or returns inside a tool call does not count, which leaves out the Google Drive, Gmail, and Microsoft 365 connectors. A transfer on a day when the user had no other activity is not reported. Null when the organization has a customer-managed encryption key, when the row is filtered by project, when no covered day was measured, or when the value cannot be read for the request. Counted from 2026-12-14; a date range that starts earlier covers only the days from that date onward.

  - `connector_file_upload_count: number or null`

    Number of completed connector file uploads by the user, from any product. File content that a connector takes or returns inside a tool call does not count, which leaves out the Google Drive, Gmail, and Microsoft 365 connectors. A transfer on a day when the user had no other activity is not reported. Null when the organization has a customer-managed encryption key, when the row is filtered by project, when no covered day was measured, or when the value cannot be read for the request. Counted from 2026-12-14; a date range that starts earlier covers only the days from that date onward.

  - `cowork_metrics: BetaAnalyticsCoworkMetrics`

    Cowork activity metrics for a single user on a given day.

    - `action_count: number`

      Number of tool actions completed in Cowork sessions.

    - `artifacts_created_count: number`

      Number of artifacts created in Cowork sessions: an artifact counts once, on the day a session first saves it. Counted from 2026-08-17; 0 on earlier days. Exact in date-range mode: a creation belongs to exactly one day, so the per-day counts never overlap and their sum over the window is the exact count of distinct creations in it.

    - `connectors_used_count: number`

      Total number of connector invocations in Cowork sessions.

    - `dispatch_turn_count: number`

      Number of Dispatch (background agent) turns completed.

    - `distinct_connectors_used_count: number or null`

      Number of distinct connectors used in Cowork sessions. Approximate (typical error <2%) in date-range mode. Null on aggregated rows where a distinct count cannot be computed.

    - `distinct_plugins_used_count: number or null`

      Number of distinct plugins used in Cowork sessions. Null while Cowork plugin-use metrics are not enabled for this organization. Approximate (typical error <2%) in date-range mode. Null on aggregated rows where a distinct count cannot be computed.

    - `distinct_session_count: number or null`

      Number of distinct Cowork sessions. Approximate (typical error <2%) in date-range mode. Null on aggregated rows where a distinct count cannot be computed.

    - `distinct_skills_used_count: number or null`

      Number of distinct skills used in Cowork sessions. Approximate (typical error <2%) in date-range mode. Null on aggregated rows where a distinct count cannot be computed.

    - `edit_tool_count: number or null`

      Number of successful Edit tool calls in Cowork sessions. Null while the file-edit metrics are not enabled for this organization.

    - `file_edit_count: number or null`

      Number of successful file-edit tool calls (Edit, MultiEdit, Write, NotebookEdit) in Cowork sessions. Null, never 0, while the file-edit metrics are not enabled for this organization.

    - `message_count: number`

      Number of messages sent in Cowork sessions.

    - `multi_edit_tool_count: number or null`

      Number of successful MultiEdit tool calls in Cowork sessions. Null while the file-edit metrics are not enabled for this organization.

    - `notebook_edit_tool_count: number or null`

      Number of successful NotebookEdit tool calls in Cowork sessions. Null while the file-edit metrics are not enabled for this organization.

    - `plugins_used_count: number or null`

      Total number of plugin invocations in Cowork sessions. Null while Cowork plugin-use metrics are not enabled for this organization.

    - `sessions_with_file_edits_count: number or null`

      Number of distinct Cowork sessions with at least one successful file-edit tool call. Null while the file-edit metrics are not enabled for this organization. Approximate (typical error <2%) in date-range mode. Null on aggregated rows where a distinct count cannot be computed.

    - `skills_used_count: number`

      Total number of skill invocations in Cowork sessions.

    - `write_tool_count: number or null`

      Number of successful Write tool calls in Cowork sessions. Null while the file-edit metrics are not enabled for this organization.

  - `design_metrics: BetaAnalyticsDesignMetrics`

    Claude Design activity metrics for a single user on a given day.

    - `distinct_projects_created_count: number`

      Number of distinct Claude Design projects created. Exact in date-range mode: a creation belongs to exactly one day, so the per-day counts never overlap and their sum over the window is the exact count of distinct creations in it.

    - `distinct_projects_used_count: number or null`

      Number of distinct Claude Design projects the user worked in. Approximate (typical error <2%) in date-range mode. Null on aggregated rows where a distinct count cannot be computed.

    - `distinct_session_count: number or null`

      Number of distinct Claude Design sessions. Approximate (typical error <2%) in date-range mode. Null on aggregated rows where a distinct count cannot be computed.

    - `message_count: number`

      Number of messages sent in Claude Design sessions.

  - `distinct_user_count: number or null`

    Number of distinct active users represented by this row. Only set for grouped rollups (`group_by[]`); null for per-user rows. In date-range mode, recomputed as an exact distinct count of the group's active members over the requested window, never a sum of per-day values.

  - `office_metrics: BetaAnalyticsOfficeMetrics`

    Office Agent activity metrics for a single user on a given day, broken out by Office product.

    - `excel: BetaAnalyticsOfficeProductMetrics`

      Office Agent activity metrics for a single user on a given day within Excel.

      - `connectors_used_count: number`

        Number of MCP connector invocations.

      - `distinct_connectors_used_count: number or null`

        Number of distinct MCP connectors used. Approximate (typical error <2%) in date-range mode. Null on aggregated rows where a distinct count cannot be computed.

      - `distinct_session_count: number or null`

        Number of distinct Office Agent sessions. Approximate (typical error <2%) in date-range mode. Null on aggregated rows where a distinct count cannot be computed.

      - `distinct_skills_used_count: number or null`

        Number of distinct skills used. Approximate (typical error <2%) in date-range mode. Null on aggregated rows where a distinct count cannot be computed.

      - `message_count: number`

        Number of messages sent.

      - `skills_used_count: number`

        Number of skill invocations.

    - `outlook: BetaAnalyticsOfficeProductMetrics`

      Office Agent activity metrics for a single user on a given day within Outlook.

    - `powerpoint: BetaAnalyticsOfficeProductMetrics`

      Office Agent activity metrics for a single user on a given day within PowerPoint.

    - `word: BetaAnalyticsOfficeProductMetrics`

      Office Agent activity metrics for a single user on a given day within Word.

  - `science_metrics: BetaAnalyticsScienceMetrics`

    Claude Science activity metrics for a single user on a given day.

    - `delegation_count: number`

      Number of delegations (handoffs to a specialized agent) in Claude Science sessions.

    - `distinct_session_count: number or null`

      Number of distinct Claude Science sessions. Approximate (typical error <2%) in date-range mode. Null on aggregated rows where a distinct count cannot be computed.

    - `message_count: number`

      Number of messages sent in Claude Science sessions.

    - `remote_compute_job_count: number`

      Number of remote compute jobs launched from Claude Science sessions.

    - `skills_used_count: number`

      Total number of skill invocations in Claude Science sessions.

  - `user: BetaAnalyticsUser or null`

    The user this row describes. Null on rows aggregated across users.

    - `type: "user"`

      Object type. Always `user`.

      default: user

    - `id: string`

      Tagged user identifier (e.g. `user_...`).

    - `email_address: string`

      Email address of the user.

  - `web_search_count: number`

    Number of web searches performed.

  - `chat_cowork_unified_metrics: optional BetaAnalyticsChatCoworkUnifiedMetrics or null`

    Activity recorded while the member had Chat and Cowork unified (Cowork's features inside claude.ai chat) turned on, split into `chat` (chat activity) and `sessions` (Cowork activity). Omitted from the response where Chat and Cowork unified is not available.

    - `chat: BetaAnalyticsChatCoworkUnifiedChatMetrics`

      Chat activity recorded while members had Chat and Cowork unified turned on.

      - `connectors_used_count: number`

        Same measure as `chat_metrics.connectors_used_count`, for activity recorded while members had Chat and Cowork unified turned on.

      - `distinct_artifacts_created_count: number`

        Same measure as `chat_metrics.distinct_artifacts_created_count`, for activity recorded while members had Chat and Cowork unified turned on. Exact in date-range mode: a creation belongs to exactly one day, so the per-day counts never overlap and their sum over the window is the exact count of distinct creations in it.

      - `distinct_connectors_used_count: number or null`

        Same measure as `chat_metrics.distinct_connectors_used_count`, for activity recorded while members had Chat and Cowork unified turned on. Approximate (typical error <2%) in date-range mode. Null on aggregated rows where a distinct count cannot be computed.

      - `distinct_conversation_count: number or null`

        Number of distinct chat conversations the user participated in while they had Chat and Cowork unified turned on. A chat can be left out on a day when all its messages count in `sessions.message_count`. Approximate (typical error <2%) in date-range mode. Null on aggregated rows where a distinct count cannot be computed.

      - `distinct_files_uploaded_count: number or null`

        Number of distinct files linked to the user while they had Chat and Cowork unified turned on, such as files they upload and images Claude's tools return while it works. Unlike `chat_metrics.distinct_files_uploaded_count`, it often includes files Claude delivers to them in Chat. Long text pasted into Chat usually counts as one file. Approximate (typical error <2%) in date-range mode. Null on aggregated rows where a distinct count cannot be computed.

      - `distinct_projects_created_count: number`

        Same measure as `chat_metrics.distinct_projects_created_count`, for activity recorded while members had Chat and Cowork unified turned on. Exact in date-range mode: a creation belongs to exactly one day, so the per-day counts never overlap and their sum over the window is the exact count of distinct creations in it.

      - `distinct_projects_used_count: number or null`

        Same measure as `chat_metrics.distinct_projects_used_count`, for activity recorded while members had Chat and Cowork unified turned on. Approximate (typical error <2%) in date-range mode. Null on aggregated rows where a distinct count cannot be computed.

      - `distinct_shared_artifacts_viewed_count: number or null`

        Always null: shared-artifact views are not currently measured.

      - `distinct_skills_used_count: number or null`

        Same measure as `chat_metrics.distinct_skills_used_count`, for activity recorded while members had Chat and Cowork unified turned on. Approximate (typical error <2%) in date-range mode. Null on aggregated rows where a distinct count cannot be computed.

      - `message_count: number`

        Number of chat messages sent while members had Chat and Cowork unified turned on. A chat can start counting as a Cowork session, for example when Claude runs code or edits a file in it. Later messages in that chat can then count in `sessions.message_count` instead of here, so this count is not directly comparable with `chat_metrics.message_count`.

      - `shared_conversations_viewed_count: number`

        Same measure as `chat_metrics.shared_conversations_viewed_count`, for activity recorded while members had Chat and Cowork unified turned on.

      - `thinking_message_count: number`

        Number of chat messages that used extended thinking while members had Chat and Cowork unified turned on. Excludes messages counted in `sessions.message_count`; `sessions` has no thinking count of its own.

    - `sessions: BetaAnalyticsChatCoworkUnifiedSessionsMetrics`

      Cowork session activity recorded while members had Chat and Cowork unified turned on.

      - `action_count: number`

        Same measure as `cowork_metrics.action_count`, for activity recorded while members had Chat and Cowork unified turned on.

      - `artifacts_created_count: number`

        Same measure as `cowork_metrics.artifacts_created_count`, for activity recorded while members had Chat and Cowork unified turned on. Exact in date-range mode: a creation belongs to exactly one day, so the per-day counts never overlap and their sum over the window is the exact count of distinct creations in it.

      - `connectors_used_count: number`

        Same measure as `cowork_metrics.connectors_used_count`, for activity recorded while members had Chat and Cowork unified turned on.

      - `dispatch_turn_count: number`

        Same measure as `cowork_metrics.dispatch_turn_count`, for activity recorded while members had Chat and Cowork unified turned on.

      - `distinct_connectors_used_count: number or null`

        Same measure as `cowork_metrics.distinct_connectors_used_count`, for activity recorded while members had Chat and Cowork unified turned on. Approximate (typical error <2%) in date-range mode. Null on aggregated rows where a distinct count cannot be computed.

      - `distinct_plugins_used_count: number or null`

        Same measure as `cowork_metrics.distinct_plugins_used_count`, for activity recorded while members had Chat and Cowork unified turned on. Approximate (typical error <2%) in date-range mode. Null on aggregated rows where a distinct count cannot be computed.

      - `distinct_session_count: number or null`

        Same measure as `cowork_metrics.distinct_session_count`, for activity recorded while members had Chat and Cowork unified turned on. Approximate (typical error <2%) in date-range mode. Null on aggregated rows where a distinct count cannot be computed.

      - `distinct_skills_used_count: number or null`

        Same measure as `cowork_metrics.distinct_skills_used_count`, for activity recorded while members had Chat and Cowork unified turned on. Approximate (typical error <2%) in date-range mode. Null on aggregated rows where a distinct count cannot be computed.

      - `edit_tool_count: number or null`

        Same measure as `cowork_metrics.edit_tool_count`, for activity recorded while members had Chat and Cowork unified turned on.

      - `file_edit_count: number or null`

        Same measure as `cowork_metrics.file_edit_count`, for activity recorded while members had Chat and Cowork unified turned on.

      - `message_count: number`

        Same measure as `cowork_metrics.message_count`, for activity recorded while members had Chat and Cowork unified turned on.

      - `multi_edit_tool_count: number or null`

        Same measure as `cowork_metrics.multi_edit_tool_count`, for activity recorded while members had Chat and Cowork unified turned on. Claude no longer has a multi-edit tool, so expect 0 when not null; each edit is now a separate Edit tool call, counted in `edit_tool_count` and `file_edit_count`.

      - `notebook_edit_tool_count: number or null`

        Same measure as `cowork_metrics.notebook_edit_tool_count`, for activity recorded while members had Chat and Cowork unified turned on.

      - `plugins_used_count: number or null`

        Same measure as `cowork_metrics.plugins_used_count`, for activity recorded while members had Chat and Cowork unified turned on.

      - `sessions_with_file_edits_count: number or null`

        Same measure as `cowork_metrics.sessions_with_file_edits_count`, for activity recorded while members had Chat and Cowork unified turned on. Approximate (typical error <2%) in date-range mode. Null on aggregated rows where a distinct count cannot be computed.

      - `skills_used_count: number`

        Same measure as `cowork_metrics.skills_used_count`, for activity recorded while members had Chat and Cowork unified turned on.

      - `write_tool_count: number or null`

        Same measure as `cowork_metrics.write_tool_count`, for activity recorded while members had Chat and Cowork unified turned on.

  - `claude_tag_metrics: optional BetaAnalyticsClaudeTagMetrics or null`

    Claude Tag activity in Slack by a user who has linked a Claude account. Activity by Slack users who have not linked an account appears only in the `/summaries` Claude Tag counts, so these rows do not add up to those counts. Omitted from the response on deployments that do not offer Claude Tag reporting.

    - `active_day_count: number or null`

      1 on a day the user was active in Claude Tag in Slack, otherwise 0. Summed over the window in date-range mode, so it is the number of active days; on grouped rows, the total of each member's active days. Null when Claude Tag data cannot be read for the request. Otherwise, 0 on a row filtered by project, and null on any other row when no covered day was measured.

    - `active_message_count: number or null`

      Number of the user's Slack messages that made them active: @-mentions, direct messages, group direct message asks, and thread posts Claude answered. Other messages are not counted. Null when Claude Tag data cannot be read for the request. Otherwise, 0 on a row filtered by project, and null on any other row when no covered day was measured.

  - `last_activity_date: optional string or null`

    Most recent UTC day (YYYY-MM-DD) within the requested window on which the user had any counted activity. In single-day mode, this equals the requested `date`. In date-range rollup mode, it is the latest active day from `starting_date` (inclusive) to `ending_date` (exclusive), never a day earlier than the window start.

    On filtered requests (`filter[]`), only days matching the filter count: with `filter[]=rbac_group_id:{id}`, it is the last day the user was active while a member of that group, consistent with the row's other metrics. On grouped (`group_by[]`) rows, it is the latest day any member of the group was active (the requested `date` in single-day mode). Omitted from the response while last-activity reporting is not enabled for this organization.

    format: date

  - `rbac_group_id: optional string or null`

    Tagged RBAC group identifier (`rbac_group_...`), matching the spend-limits API spelling. Present only when the request is grouped by `rbac_group_id`.

  - `rbac_group_name: optional string or null`

    Resolved RBAC group display name, alongside `rbac_group_id` when name resolution is available. Null if the group has been deleted or its name could not be resolved; `rbac_group_id` remains the stable key.
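
Several fields above behave differently in date-range mode depending on whether per-day values can overlap. The sketch below uses a hypothetical activity log (the days, conversation IDs, and helper names are all invented for illustration) to show why a message count can be summed across days while a distinct conversation count cannot, and how a last-activity day stays inside the window. It is not how the API computes these values; the API describes its own range values for such fields as approximate.

```bash
# Hypothetical log: one "day conversation_id" line per message.
activity_log() {
  printf '%s\n' \
    '2026-09-01 conv_a' \
    '2026-09-01 conv_a' \
    '2026-09-01 conv_b' \
    '2026-09-02 conv_a' \
    '2026-09-04 conv_c'
}

# Keep lines whose day is in [start, stop). ISO dates compare correctly as strings.
in_window() {
  awk -v start="$1" -v stop="$2" '$1 >= start && $1 < stop'
}

# Print the number of input lines.
count() {
  awk 'END { print NR }'
}

window=$(activity_log | in_window 2026-09-01 2026-09-04)

# Addable counter: every message belongs to exactly one day.
messages=$(printf '%s\n' "$window" | count)
# Sum of per-day distinct counts: conv_a is counted once on each active day.
summed_daily=$(printf '%s\n' "$window" | sort -u | count)
# Distinct count recomputed over the whole window.
range_distinct=$(printf '%s\n' "$window" | cut -d' ' -f2 | sort -u | count)
# Latest active day inside the window (the exclusive end day is dropped).
last_day=$(printf '%s\n' "$window" | cut -d' ' -f1 | sort | tail -n 1)

echo "messages=$messages summed_daily=$summed_daily range_distinct=$range_distinct last_day=$last_day"
# messages=4 summed_daily=3 range_distinct=2 last_day=2026-09-02
```

Summing daily rows on the client would report 3 conversations where only 2 exist, so prefer a date-range request when you need a distinct count over several days.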

### Beta Analytics User Actor

- `BetaAnalyticsUserActor object`

  - `type: "user_actor"`

    Actor type. Always `"user_actor"`.

  - `deleted: boolean`

    True when the account has been deleted, or when the user is no longer a member of the organization or its associated organizations (for example, their membership was removed or they were deprovisioned via your identity provider). `email_address` and `name` follow the rules described on those fields. The `user_id` is still populated for reconciliation.

  - `email_address: string or null`

    The user's email address, including for most users who are no longer members of the organization or its associated organizations. Null when the account has been deleted and for system-minted service accounts, which have no person's mailbox behind them (check `name`). Can also be withheld (null) for a user who is no longer a member.

  - `name: string or null`

    The user's full name. Null when the user has not set a name. Returns `"Deleted User"` when the account itself has been deleted, or when the user is no longer a member of the organization or its associated organizations and the organization has chosen to hide the names of removed users. Otherwise, the name stays populated for removed users unless `email_address` is withheld, in which case the name is also null. Rows for system-minted service accounts render the service name (for example, `"Claude Security"`) or null.

  - `user_id: string`

    Tagged user ID.
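
Because `name` and `email_address` can both be null and `"Deleted User"` is shared by many rows, only `user_id` reliably identifies an actor. A minimal sketch of one way to pick a display label follows; the `actor_label` helper, its fallback order, the convention of passing an empty string for null, and the sample values are all assumptions.

```bash
# Hypothetical helper. Arguments: name, email_address, user_id, deleted.
# Assumption: a JSON null is passed as an empty string.
actor_label() {
  name=$1 email=$2 user_id=$3 deleted=$4
  if [ "$name" = 'Deleted User' ]; then
    # The placeholder is not unique, so attach the stable key.
    label="Deleted User [$user_id]"
  elif [ -n "$name" ]; then
    label=$name
  elif [ -n "$email" ]; then
    label=$email
  else
    # user_id stays populated even when the other fields are withheld.
    label=$user_id
  fi
  if [ "$deleted" = true ]; then
    label="$label (removed)"
  fi
  printf '%s\n' "$label"
}

actor_label 'Ada Example' 'ada@example.com' user_123 false  # Ada Example
actor_label 'Deleted User' '' user_456 true                 # Deleted User [user_456] (removed)
actor_label '' '' user_789 true                             # user_789 (removed)
```

The placeholder branch deliberately does not fall back to the email address, since the organization may have chosen to hide removed users' names.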

### Beta Analytics User Group By

- `BetaAnalyticsUserGroupBy = "rbac_group_id"`

  A dimension to group user activity by.
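
Grouping by `rbac_group_id` attributes a user to every group they held, so grouped rows can sum above org-level totals. The sketch below shows that effect on hypothetical data; the user IDs, group IDs, and message counts are invented for illustration.

```bash
# Hypothetical attribution lines: "user group message_count".
# user_1 held two groups that day, so their activity appears under both.
attributions() {
  printf '%s\n' \
    'user_1 rbac_group_a 10' \
    'user_1 rbac_group_b 10' \
    'user_2 rbac_group_a 5'
}

# One aggregate row per group.
attributions | awk '{ g[$2] += $3 } END { for (k in g) print k, g[k] }' | sort

# Adding the group rows together counts user_1 twice.
grouped_sum=$(attributions | awk '{ s += $3 } END { print s }')
# Counting each user once gives the org-level total.
org_total=$(attributions | awk '!seen[$1]++ { s += $3 } END { print s }')

echo "grouped_sum=$grouped_sum org_total=$org_total"  # grouped_sum=25 org_total=15
```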

## Analytics › Summaries

### Get Activity Summaries

**GET** `/v1/organizations/analytics/summaries`

Get organization-wide activity summaries for a date range.

Returns one entry per day from `starting_date` (inclusive) to `ending_date`
(exclusive) in `data`, using the same `data` / `next_page` envelope as the
other analytics list endpoints. The series is currently returned in full, so
`next_page` is always null.

Data is typically available with a 1-day lag and may be revised by a few
percent over the following days. When `ending_date` is omitted, it defaults
to the day after the most recent available day, so the last entry covers the
most recent available day. The series can be scoped to an RBAC group via
`filter[]=rbac_group_id:{id}`. Available to organizations on a Claude
Enterprise plan. Requires an API key with the `read:analytics` scope.
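
Since the end of the range is exclusive, the number of entries is the difference between the two dates in days. A minimal sketch of that arithmetic follows, assuming GNU `date`; the helper names and the "most recent available day" value are hypothetical.

```bash
# Assumption: GNU date (the -d flag differs on BSD/macOS).
# Days since the Unix epoch for a UTC date.
epoch_day() {
  echo $(( $(date -u -d "$1" +%s) / 86400 ))
}

# Entries in [starting_date, ending_date): one per day, end excluded.
expected_entries() {
  echo $(( $(epoch_day "$2") - $(epoch_day "$1") ))
}

# Default ending_date: the day after the most recent available day.
default_ending_date() {
  date -u -d "$1 + 1 day" +%F
}

latest_available=2026-09-14  # hypothetical
ending_date=$(default_ending_date "$latest_available")
entries=$(expected_entries 2026-09-01 "$ending_date")
echo "ending_date=$ending_date entries=$entries"  # ending_date=2026-09-15 entries=14
```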

#### Query parameters

- `starting_date: string`

  UTC date in YYYY-MM-DD format. Start of the date range (inclusive). Data is typically available with a 1-day lag (varies by query; the error for a too-recent date names the latest available day) and may be revised by a few percent over the following days. No earlier than 2026-01-01.

  format: date

- `ending_date: optional string`

  UTC date in YYYY-MM-DD format. End of the date range (exclusive). Data is typically available with a 1-day lag, so this can be at most today. Today is also the default when omitted, which makes the last entry cover the most recent available day. Data may be revised by a few percent over the following days. The range may span at most 366 days.

  format: date

- `"filter[]": optional array of string`

  Filters as `dimension:value`. Only `rbac_group_id` is supported (e.g. `filter[]=rbac_group_id:{id}`); repeat the parameter to OR across groups. Scopes the whole day series to members of the matching group(s), re-aggregated from member-level activity. Org-wide seat and invite fields, and the adoption rates derived from them, are null on scoped rows. `rbac_group_id` accepts the tagged ID (`rbac_group_...`, as emitted in responses and by the spend-limits API) or a bare group UUID, and matches users who held the group at any point during each UTC day (time-of-usage attribution). At most 100 entries.

  maxItems: 100

- `limit: optional number`

  Number of results per page (1-1000, default 100). The day series (at most 366 entries) is currently returned in full in a single page, so `limit` does not yet shorten it.

  minimum: 1, maximum: 1000

- `page: optional string`

  Opaque cursor from a previous response's `next_page` field. `next_page` is currently always null, so there is never a cursor to send.
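
The parameters above can be combined into a group-scoped request by repeating `filter[]` once per group. A minimal sketch follows; the `get_summaries` wrapper and the group IDs in the usage comment are hypothetical, while the URL and headers follow this endpoint's example.

```bash
# Hypothetical wrapper. Arguments: starting_date, ending_date, then zero or more group IDs.
get_summaries() {
  start=$1 end=$2
  shift 2
  # Replace each group ID in "$@" with a filter[] argument pair.
  # Repeated filter[] values are ORed across groups.
  for group in "$@"; do
    set -- "$@" --data-urlencode "filter[]=rbac_group_id:$group"
    shift
  done
  # -G sends the data arguments as URL query parameters.
  curl -sS -G https://api.anthropic.com/v1/organizations/analytics/summaries \
    -H 'anthropic-version: 2026-10-21' \
    -H "Authorization: Bearer $ANTHROPIC_API_KEY" \
    --data-urlencode "starting_date=$start" \
    --data-urlencode "ending_date=$end" \
    "$@"
}

# Usage (hypothetical group IDs):
# get_summaries 2026-09-01 2026-09-15 rbac_group_a rbac_group_b
```

With any group passed, expect the seat, invite, and adoption-rate fields to be null in the response.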

#### Headers

- `"anthropic-version": optional string`

  The version of the Claude API you want to use.

  Read more about [versioning and our version history](https://platform.claude.com/docs/en/api/versioning?sdk=http).

#### Returns

- `data: array of BetaAnalyticsSingleDayActivitySummary`

  One entry per day in the requested range, ascending by date.

  - `assigned_seat_count: number or null`

    Number of seats currently assigned to members. Null when the response is scoped to an RBAC group, because seat assignment is org-wide and has no per-group analogue.

  - `cowork_daily_active_user_count: number`

    Number of users with Cowork activity on the requested day.

  - `cowork_monthly_active_user_count: number`

    Number of users with Cowork activity in the 30-day rolling window.

  - `cowork_weekly_active_user_count: number`

    Number of users with Cowork activity in the 7-day rolling window.

  - `daily_active_user_count: number`

    Number of users with token consumption on the requested day.

  - `daily_adoption_rate: number or null`

    Percentage of assigned seats with activity on the requested day (`DAU / assigned_seat_count * 100`). Null when the response is scoped to an RBAC group.

  - `ending_at: string`

    End of the aggregation period (exclusive), UTC midnight in RFC 3339 format (e.g. `2026-01-16T00:00:00Z`).

    format: date-time

  - `monthly_active_user_count: number`

    Number of users with token consumption in the 30-day rolling window.

  - `monthly_adoption_rate: number or null`

    Percentage of assigned seats with activity in the 30-day rolling window (`MAU / assigned_seat_count * 100`). Null when the response is scoped to an RBAC group.

  - `pending_invite_count: number or null`

    Number of pending invitations to join the organization. Null when the response is scoped to an RBAC group.

  - `starting_at: string`

    Start of the aggregation period (inclusive), UTC midnight in RFC 3339 format (e.g. `2026-01-15T00:00:00Z`).

    format: date-time

  - `weekly_active_user_count: number`

    Number of users with token consumption in the 7-day rolling window.

  - `weekly_adoption_rate: number or null`

    Percentage of assigned seats with activity in the 7-day rolling window (`WAU / assigned_seat_count * 100`). Null when the response is scoped to an RBAC group.

  - `chat_cowork_unified_daily_active_user_count: optional number or null`

    Number of users with activity in Chat and Cowork unified on the requested day. Omitted from the response where Chat and Cowork unified is not available.

  - `chat_cowork_unified_monthly_active_user_count: optional number or null`

    Number of users with activity in Chat and Cowork unified in the 28-day rolling window (30 days when the request filters by `rbac_group_id`). Omitted from the response where Chat and Cowork unified is not available.

  - `chat_cowork_unified_weekly_active_user_count: optional number or null`

    Number of users with activity in Chat and Cowork unified in the 7-day rolling window. Omitted from the response where Chat and Cowork unified is not available.

  - `chat_daily_active_user_count: optional number or null`

    Number of users with claude.ai (chat) activity on the requested day. Omitted from the response while the per-product breakdown is not enabled for this organization.

  - `chat_monthly_active_user_count: optional number or null`

    Number of users with claude.ai (chat) activity in the 30-day rolling window. Omitted from the response while the per-product breakdown is not enabled for this organization.

  - `chat_weekly_active_user_count: optional number or null`

    Number of users with claude.ai (chat) activity in the 7-day rolling window. Omitted from the response while the per-product breakdown is not enabled for this organization.

  - `claude_code_daily_active_user_count: optional number or null`

    Number of users with Claude Code activity on the requested day. Omitted from the response while the per-product breakdown is not enabled for this organization.

  - `claude_code_monthly_active_user_count: optional number or null`

    Number of users with Claude Code activity in the 30-day rolling window. Omitted from the response while the per-product breakdown is not enabled for this organization.

  - `claude_code_weekly_active_user_count: optional number or null`

    Number of users with Claude Code activity in the 7-day rolling window. Omitted from the response while the per-product breakdown is not enabled for this organization.

  - `claude_design_daily_active_user_count: optional number or null`

    Number of users with Claude Design activity on the requested day. Omitted from the response while the per-product breakdown is not enabled for this organization.

  - `claude_design_monthly_active_user_count: optional number or null`

    Number of users with Claude Design activity in the 30-day rolling window. Omitted from the response while the per-product breakdown is not enabled for this organization.

  - `claude_design_weekly_active_user_count: optional number or null`

    Number of users with Claude Design activity in the 7-day rolling window. Omitted from the response while the per-product breakdown is not enabled for this organization.

  - `claude_tag_daily_active_user_count: optional number or null`

    Number of Slack users active in Claude Tag on the requested day. Counts distinct Slack users, including users who have not linked a Claude account, so it can exceed `daily_active_user_count` and `assigned_seat_count`. Null on a day with no measured value, when Claude Tag data cannot be read for the request, and when the response is scoped to an RBAC group, because an unlinked user belongs to no group. Omitted from the response on deployments that do not offer Claude Tag reporting.

  - `claude_tag_monthly_active_user_count: optional number or null`

    Number of Slack users active in Claude Tag in the 28-day rolling window. Counts distinct Slack users, including users who have not linked a Claude account, so it can exceed `daily_active_user_count` and `assigned_seat_count`. Null on a day with no measured value, when Claude Tag data cannot be read for the request, and when the response is scoped to an RBAC group, because an unlinked user belongs to no group. Omitted from the response on deployments that do not offer Claude Tag reporting.

  - `claude_tag_weekly_active_user_count: optional number or null`

    Number of Slack users active in Claude Tag in the 7-day rolling window. Counts distinct Slack users, including users who have not linked a Claude account, so it can exceed `daily_active_user_count` and `assigned_seat_count`. Null on a day with no measured value, when Claude Tag data cannot be read for the request, and when the response is scoped to an RBAC group, because an unlinked user belongs to no group. Omitted from the response on deployments that do not offer Claude Tag reporting.

  - `office_agent_daily_active_user_count: optional number or null`

    Number of users with Claude in Office activity on the requested day. Omitted from the response while the per-product breakdown is not enabled for this organization.

  - `office_agent_monthly_active_user_count: optional number or null`

    Number of users with Claude in Office activity in the 30-day rolling window. Omitted from the response while the per-product breakdown is not enabled for this organization.

  - `office_agent_weekly_active_user_count: optional number or null`

    Number of users with Claude in Office activity in the 7-day rolling window. Omitted from the response while the per-product breakdown is not enabled for this organization.

  - `science_daily_active_user_count: optional number or null`

    Number of users with Claude Science activity on the requested day. Omitted from the response while the per-product breakdown is not enabled for this organization.

  - `science_entitled_user_count: optional number or null`

    Number of users with a Claude Science seat entitlement (per-seat RBAC) at the time of the daily snapshot. This is the top of the funnel and is independent of the org-level Claude Science toggle. Null when the response is scoped to an RBAC group, because entitlement is org-wide and has no per-group analogue. Omitted from the response while the per-product breakdown is not enabled for this organization.

  - `science_monthly_active_user_count: optional number or null`

    Number of users with Claude Science activity in the 30-day rolling window. Omitted from the response while the per-product breakdown is not enabled for this organization.

  - `science_weekly_active_user_count: optional number or null`

    Number of users with Claude Science activity in the 7-day rolling window. Omitted from the response while the per-product breakdown is not enabled for this organization.

- `next_page: string or null`

  Opaque cursor for the next page, or null if there are no more results. Currently always null: the day series is returned in full.
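
The daily, weekly, and monthly adoption rates share one formula: active users divided by `assigned_seat_count`, times 100. A minimal sketch for reproducing them follows; the helper name, the sample counts, and the two-decimal rounding are not specified by the API.

```bash
# Hypothetical helper. Arguments: active user count, assigned_seat_count.
adoption_rate() {
  # Group-scoped rows have a null seat count, so the rate is null too.
  if [ "$2" = null ]; then
    echo null
    return
  fi
  # Assumption: two decimal places are enough for display.
  awk -v active="$1" -v seats="$2" 'BEGIN { printf "%.2f\n", active / seats * 100 }'
}

adoption_rate 45 180   # 25.00
adoption_rate 45 null  # null
```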

#### Example

```bash
curl -G https://api.anthropic.com/v1/organizations/analytics/summaries \
    -H 'anthropic-version: 2026-10-21' \
    -H "Authorization: Bearer $ANTHROPIC_API_KEY" \
    -d 'starting_date=2026-09-01'
```

##### Response (200)

```json
{
  "data": [
    {
      "assigned_seat_count": 0,
      "cowork_daily_active_user_count": 0,
      "cowork_monthly_active_user_count": 0,
      "cowork_weekly_active_user_count": 0,
      "daily_active_user_count": 0,
      "daily_adoption_rate": 0,
      "ending_at": "2019-12-27T18:11:19.117Z",
      "monthly_active_user_count": 0,
      "monthly_adoption_rate": 0,
      "pending_invite_count": 0,
      "starting_at": "2019-12-27T18:11:19.117Z",
      "weekly_active_user_count": 0,
      "weekly_adoption_rate": 0,
      "chat_cowork_unified_daily_active_user_count": 0,
      "chat_cowork_unified_monthly_active_user_count": 0,
      "chat_cowork_unified_weekly_active_user_count": 0,
      "chat_daily_active_user_count": 0,
      "chat_monthly_active_user_count": 0,
      "chat_weekly_active_user_count": 0,
      "claude_code_daily_active_user_count": 0,
      "claude_code_monthly_active_user_count": 0,
      "claude_code_weekly_active_user_count": 0,
      "claude_design_daily_active_user_count": 0,
      "claude_design_monthly_active_user_count": 0,
      "claude_design_weekly_active_user_count": 0,
      "claude_tag_daily_active_user_count": 0,
      "claude_tag_monthly_active_user_count": 0,
      "claude_tag_weekly_active_user_count": 0,
      "office_agent_daily_active_user_count": 0,
      "office_agent_monthly_active_user_count": 0,
      "office_agent_weekly_active_user_count": 0,
      "science_daily_active_user_count": 0,
      "science_entitled_user_count": 0,
      "science_monthly_active_user_count": 0,
      "science_weekly_active_user_count": 0
    }
  ],
  "next_page": "next_page"
}
```

## Analytics › Users

### List User Activity

**GET** `/v1/organizations/analytics/users`

Get per-user activity for a given day or date range, with cursor-based pagination.

Returns activity metrics for each user in the organization, sorted by email
address by default. Use `group_by[]` for per-RBAC-group aggregates, or
`filter[]` to scope results to specific members, groups, or a chat project.
Available to organizations on a Claude Enterprise plan. Requires an API key
with the `read:analytics` scope.
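
To read every row, pass each response's `next_page` value back as `page` until it is null. A minimal sketch follows; the function names are hypothetical, the headers mirror the summaries example, and it assumes the original query parameters are repeated on each page and that the cursor contains no escaped quotes.

```bash
# Hypothetical helper. Arguments: date, cursor (empty for the first page).
fetch_users_page() {
  day=$1
  if [ -n "$2" ]; then
    set -- --data-urlencode "page=$2"
  else
    set --
  fi
  # -f makes curl exit non-zero on HTTP errors so the loop can stop.
  curl -fsS -G https://api.anthropic.com/v1/organizations/analytics/users \
    -H 'anthropic-version: 2026-10-21' \
    -H "Authorization: Bearer $ANTHROPIC_API_KEY" \
    --data-urlencode "date=$day" \
    --data-urlencode 'limit=1000' \
    "$@"
}

# Print each page's JSON body until next_page is null.
list_users_for_day() {
  cursor=''
  while :; do
    body=$(fetch_users_page "$1" "$cursor") || return 1
    printf '%s\n' "$body"
    # Assumption: the cursor has no escaped quotes. Yields "" when next_page is null.
    cursor=$(printf '%s\n' "$body" | sed -n 's/.*"next_page": *"\([^"]*\)".*/\1/p')
    [ -n "$cursor" ] || break
  done
}

# Usage:
# list_users_for_day 2026-09-01
```

The `sed` extraction keeps the sketch dependency-free; where `jq` is installed, `jq -r '.next_page // empty'` is a sturdier way to read the cursor.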

#### Query parameters

- `date: optional string`

  UTC date in YYYY-MM-DD format. The day to get user activity for. Data is typically available with a 1-day lag (varies by query; the error for a too-recent date names the latest available day) and may be revised by a few percent over the following days. No earlier than 2026-01-01.

  format: date

- `ending_date: optional string`

  UTC date in YYYY-MM-DD format. End of the date range (exclusive); only valid with `starting_date`. Data is typically available with a 1-day lag (varies by query; the error for a too-recent date names the latest available day), so this can be at most today. Today is also the default when omitted; the default is resolved once, when the first page is served, and reused for the rest of the pagination sequence. At most 366 days after `starting_date`.

  format: date

- `"filter[]": optional array of string`

  Filters as `dimension:value`, e.g. `filter[]=rbac_group_id:{id}`. Repeated values within one dimension are combined with OR; different dimensions are combined with AND. Supported dimensions on this endpoint: `project_id`, `rbac_group_id`, `user_id`. An unsupported dimension returns 400. At most 100 entries.

  Value forms: `project_id` takes a tagged project ID (`claude_proj_...`); `rbac_group_id` takes the tagged ID (`rbac_group_...`, as emitted in responses and by the spend-limits API) or a bare group UUID, and matches users who held the group at any point during each covered UTC day (time-of-usage attribution); `user_id` takes a tagged user ID (`user_...`), as emitted in responses.

  A `project_id` filter limits each member's row to their claude.ai chat activity in that project and cannot be combined with `group_by[]` or an `rbac_group_id` filter. On these rows, every count in `chat_cowork_unified_metrics.sessions` is 0, because sessions are not measured per project. On any day a member sent a chat message in Chat and Cowork unified, all of that member's project activity for the day is counted in `chat_cowork_unified_metrics.chat` instead of `chat_metrics`.

  maxItems: 100

- `"group_by[]": optional array of BetaAnalyticsUserGroupBy`

  Dimensions to break results out by (e.g. `group_by[]=rbac_group_id`). Supported on this endpoint: `rbac_group_id`. Rows are already per-member, so the one supported grouping aggregates them per RBAC group instead. Grouped rows carry the requested dimension values as additional fields and paginate like ungrouped responses via `next_page`; an unsupported dimension returns 400. `rbac_group_id` attributes a user to every group they held at any point during each covered UTC day, so grouped rows are not an exclusive partition and can sum above org-level totals. At most 100 entries.

  maxItems: 100

- `limit: optional number`

  Number of results per page (1-1000, default 100).

  minimum: 1, maximum: 1000

- `order: optional BetaAnalyticsOrder`

  Sort direction: `asc` or `desc`. Defaults to `asc` for the endpoint's sort column and to `desc` when `order_by` names a metric (a top-N ranking). Applies to `order_by`, or to the endpoint's default sort field when `order_by` is omitted.

  - `"asc"`

  - `"desc"`

- `order_by: optional string`

  Sort field. Supported on this endpoint: `email_address`, `chat_cowork_unified_metrics.chat.message_count`, `chat_cowork_unified_metrics.sessions.action_count`, `chat_cowork_unified_metrics.sessions.artifacts_created_count`, `chat_cowork_unified_metrics.sessions.file_edit_count`, `chat_cowork_unified_metrics.sessions.message_count`, `chat_metrics.distinct_skills_used_count`, `chat_metrics.message_count`, `claude_code_metrics.core_metrics.artifacts_created_count`, `claude_code_metrics.core_metrics.commit_count`, `claude_code_metrics.core_metrics.distinct_session_count`, `claude_code_metrics.core_metrics.lines_of_code.added_count`, `claude_code_metrics.core_metrics.lines_of_code.removed_count`, `claude_code_metrics.core_metrics.pull_request_count`, `cowork_metrics.action_count`, `cowork_metrics.artifacts_created_count`, `cowork_metrics.distinct_connectors_used_count`, `cowork_metrics.distinct_plugins_used_count`, `cowork_metrics.distinct_session_count`, `cowork_metrics.file_edit_count`, `cowork_metrics.message_count`, `design_metrics.distinct_projects_used_count`, `design_metrics.distinct_session_count`, `design_metrics.message_count`, `last_activity_date`, `office_metrics.excel.distinct_session_count`, `office_metrics.excel.message_count`, `office_metrics.outlook.distinct_session_count`, `office_metrics.outlook.message_count`, `office_metrics.powerpoint.distinct_session_count`, `office_metrics.powerpoint.message_count`, `office_metrics.word.distinct_session_count`, `office_metrics.word.message_count`, `web_search_count`. An unsupported value returns 400.

  The default is `email_address`. If the request also has `group_by[]`, sending `order_by=email_address`, or sending `order` without `order_by`, returns 400. `last_activity_date` can be used only with `starting_date`. The `chat_cowork_unified_metrics` values can be used only where Chat and Cowork unified is available. With a `project_id` filter, the only metrics supported are `chat_metrics.message_count`, `chat_cowork_unified_metrics.chat.message_count`, and `last_activity_date`.

- `page: optional string`

  Opaque cursor from a previous response's `next_page` field.

- `starting_date: optional string`

  UTC date in YYYY-MM-DD format. Start of a date range (inclusive). Use either `date` or `starting_date`, not both. No earlier than 2026-01-01.

  Enables rollup mode: one row per entity, aggregated over the whole range. Addable counters are summed across days. A distinct count is never summed where summing could double-count. Its range value is instead recomputed exactly over the window, approximate with typical error under 2%, null, or (for the creation-event counts, whose per-day values cannot overlap) a per-day sum that is itself exact. Each field's own description says which applies.

  Data is typically available with a 1-day lag (varies by query; the error for a too-recent date names the latest available day) and may be revised by a few percent over the following days.

  format: date
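
A minimal sketch of combining these parameters into a top-N ranking over a date range. The helper name `top_users_by_metric` is hypothetical, and the sketch assumes the same URL and headers as this endpoint's curl example. It fetches only the first page.

```bash
# top_users_by_metric is a hypothetical helper, not part of any SDK.
# Usage: top_users_by_metric METRIC STARTING_DATE ENDING_DATE
top_users_by_metric() {
  local metric="$1" start="$2" end="$3"
  # -G sends the --data-urlencode pairs as query parameters on a GET request.
  # `order` is omitted because it defaults to desc when order_by names a metric.
  curl -sS -G https://api.anthropic.com/v1/organizations/analytics/users \
    -H 'anthropic-version: 2026-10-21' \
    -H "Authorization: Bearer $ANTHROPIC_API_KEY" \
    --data-urlencode "starting_date=$start" \
    --data-urlencode "ending_date=$end" \
    --data-urlencode "order_by=$metric"
}
```

For example, `top_users_by_metric claude_code_metrics.core_metrics.commit_count 2026-03-01 2026-04-01` requests March 1 through March 31, because `ending_date` is exclusive.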

#### Headers

- `"anthropic-version": optional string`

  The version of the Claude API you want to use.

  Read more about [versioning and our version history](https://platform.claude.com/docs/en/api/versioning?sdk=http).

#### Returns

- `data: array of BetaAnalyticsUserActivity`

  - `chat_metrics: BetaAnalyticsChatMetrics`

    Claude.ai activity metrics for a single user on a given day.

    - `connectors_used_count: number`

      Number of MCP connector invocations.

    - `distinct_artifacts_created_count: number`

      Number of distinct artifacts created. Exact in date-range mode: a creation belongs to exactly one day, so the per-day counts never overlap and their sum over the window is the exact count of distinct creations in it.

    - `distinct_connectors_used_count: number or null`

      Distinct claude.ai connectors this user used. Excludes calls whose connector could not be identified and all calls from organizations with zero data retention. Approximate (typical error <2%) in date-range mode. Null on aggregated rows where a distinct count cannot be computed.

    - `distinct_conversation_count: number or null`

      Number of distinct conversations the user participated in. Approximate (typical error <2%) in date-range mode. Null on aggregated rows where a distinct count cannot be computed.

    - `distinct_files_uploaded_count: number or null`

      Number of distinct files linked to the user. This includes files they upload and images Claude's tools return while it works, but usually not files Claude delivers to them in Chat. An image or PDF uploaded to a chat while code execution and file creation is on often counts as two files. Long text pasted into Chat usually counts as one file. Approximate (typical error <2%) in date-range mode. Null on aggregated rows where a distinct count cannot be computed.

    - `distinct_projects_created_count: number`

      Number of distinct projects created. Exact in date-range mode: a creation belongs to exactly one day, so the per-day counts never overlap and their sum over the window is the exact count of distinct creations in it.

    - `distinct_projects_used_count: number or null`

      Number of distinct projects used. Approximate (typical error <2%) in date-range mode. Null on aggregated rows where a distinct count cannot be computed.

    - `distinct_shared_artifacts_viewed_count: number or null`

      Number of distinct shared artifacts the user viewed. Approximate (typical error <2%) in date-range mode. Null on aggregated rows where a distinct count cannot be computed.

    - `distinct_skills_used_count: number or null`

      Number of distinct skills used. Approximate (typical error <2%) in date-range mode. Null on aggregated rows where a distinct count cannot be computed.

    - `message_count: number`

      Number of messages sent.

    - `shared_conversations_viewed_count: number`

      Number of times the user opened a shared conversation in a project.

    - `thinking_message_count: number`

      Number of messages that used extended thinking.

  - `claude_apps_tagged_request_count: number or null`

    Number of the user's requests to Claude models that ran under a tag, across all products. A request in a project counts if the project has a tag. Any other request counts if its chat or session has one. A recent day's count can still grow. Null if tags aren't available to the organization, the date range is over 31 days, rows are grouped, the request filters by `rbac_group_id` or `project_id`, or the counts can't be read.

  - `claude_code_metrics: BetaAnalyticsClaudeCodeMetrics`

    Claude Code activity metrics for a single user on a given day.

    - `core_metrics: BetaAnalyticsCoreCodeMetrics`

      Core Claude Code activity metrics for a single user on a given day.

      - `artifacts_created_count: number`

        Number of artifacts created in Claude Code sessions: an artifact counts once, on the day a session first saves it. Counted from 2026-08-17; 0 on earlier days. Exact in date-range mode: a creation belongs to exactly one day, so the per-day counts never overlap and their sum over the window is the exact count of distinct creations in it.

      - `commit_count: number`

        Number of commits made via Claude Code.

      - `distinct_session_count: number or null`

        Number of distinct Claude Code sessions. On aggregated rows and in date-range mode: summed per-day distinct counts. A session essentially never spans a UTC day, so the sum is in practice the true distinct count.

      - `lines_of_code: BetaAnalyticsLinesOfCode`

        Lines of code added and removed via Claude Code.

        - `added_count: number`

          Lines of code added.

        - `removed_count: number`

          Lines of code removed.

      - `pull_request_count: number`

        Number of pull requests created via Claude Code.

    - `tool_actions: BetaAnalyticsToolActions`

      Per-tool accepted/rejected counts for Claude Code file modification tools.

      - `edit_tool: BetaAnalyticsToolActionCounts`

        Accepted/rejected counts for a single Claude Code tool type.

        - `accepted_count: number`

          Number of tool proposals accepted.

        - `rejected_count: number`

          Number of tool proposals rejected.

      - `multi_edit_tool: BetaAnalyticsToolActionCounts`

        Accepted/rejected counts for a single Claude Code tool type.

      - `notebook_edit_tool: BetaAnalyticsToolActionCounts`

        Accepted/rejected counts for a single Claude Code tool type.

      - `write_tool: BetaAnalyticsToolActionCounts`

        Accepted/rejected counts for a single Claude Code tool type.

  - `connector_file_download_count: number or null`

    Number of completed connector file downloads by the user, into any product. File content that a connector takes or returns inside a tool call does not count, which leaves out the Google Drive, Gmail, and Microsoft 365 connectors. A transfer on a day when the user had no other activity is not reported. Null if the organization has a customer-managed encryption key, the row is filtered by project, no covered day was measured, or the value cannot be read for the request. Counted from 2026-12-14; a date range that starts earlier covers only the days since.

  - `connector_file_upload_count: number or null`

    Number of completed connector file uploads by the user, from any product. File content that a connector takes or returns inside a tool call does not count, which leaves out the Google Drive, Gmail, and Microsoft 365 connectors. A transfer on a day when the user had no other activity is not reported. Null if the organization has a customer-managed encryption key, the row is filtered by project, no covered day was measured, or the value cannot be read for the request. Counted from 2026-12-14; a date range that starts earlier covers only the days since.

  - `cowork_metrics: BetaAnalyticsCoworkMetrics`

    Cowork activity metrics for a single user on a given day.

    - `action_count: number`

      Number of tool actions completed in Cowork sessions.

    - `artifacts_created_count: number`

      Number of artifacts created in Cowork sessions: an artifact counts once, on the day a session first saves it. Counted from 2026-08-17; 0 on earlier days. Exact in date-range mode: a creation belongs to exactly one day, so the per-day counts never overlap and their sum over the window is the exact count of distinct creations in it.

    - `connectors_used_count: number`

      Total number of connector invocations in Cowork sessions.

    - `dispatch_turn_count: number`

      Number of Dispatch (background agent) turns completed.

    - `distinct_connectors_used_count: number or null`

      Number of distinct connectors used in Cowork sessions. Approximate (typical error <2%) in date-range mode. Null on aggregated rows where a distinct count cannot be computed.

    - `distinct_plugins_used_count: number or null`

      Number of distinct plugins used in Cowork sessions. Null while Cowork plugin-use metrics are not enabled for this organization. Approximate (typical error <2%) in date-range mode. Null on aggregated rows where a distinct count cannot be computed.

    - `distinct_session_count: number or null`

      Number of distinct Cowork sessions. Approximate (typical error <2%) in date-range mode. Null on aggregated rows where a distinct count cannot be computed.

    - `distinct_skills_used_count: number or null`

      Number of distinct skills used in Cowork sessions. Approximate (typical error <2%) in date-range mode. Null on aggregated rows where a distinct count cannot be computed.

    - `edit_tool_count: number or null`

      Number of successful Edit tool calls in Cowork sessions. Null while the file-edit metrics are not enabled for this organization.

    - `file_edit_count: number or null`

      Number of successful file-edit tool calls (Edit, MultiEdit, Write, NotebookEdit) in Cowork sessions. Null, never 0, while the file-edit metrics are not enabled for this organization.

    - `message_count: number`

      Number of messages sent in Cowork sessions.

    - `multi_edit_tool_count: number or null`

      Number of successful MultiEdit tool calls in Cowork sessions. Null while the file-edit metrics are not enabled for this organization.

    - `notebook_edit_tool_count: number or null`

      Number of successful NotebookEdit tool calls in Cowork sessions. Null while the file-edit metrics are not enabled for this organization.

    - `plugins_used_count: number or null`

      Total number of plugin invocations in Cowork sessions. Null while Cowork plugin-use metrics are not enabled for this organization.

    - `sessions_with_file_edits_count: number or null`

      Number of distinct Cowork sessions with at least one successful file-edit tool call. Null while the file-edit metrics are not enabled for this organization. Approximate (typical error <2%) in date-range mode. Null on aggregated rows where a distinct count cannot be computed.

    - `skills_used_count: number`

      Total number of skill invocations in Cowork sessions.

    - `write_tool_count: number or null`

      Number of successful Write tool calls in Cowork sessions. Null while the file-edit metrics are not enabled for this organization.

  - `design_metrics: BetaAnalyticsDesignMetrics`

    Claude Design activity metrics for a single user on a given day.

    - `distinct_projects_created_count: number`

      Number of distinct Claude Design projects created. Exact in date-range mode: a creation belongs to exactly one day, so the per-day counts never overlap and their sum over the window is the exact count of distinct creations in it.

    - `distinct_projects_used_count: number or null`

      Number of distinct Claude Design projects the user worked in. Approximate (typical error <2%) in date-range mode. Null on aggregated rows where a distinct count cannot be computed.

    - `distinct_session_count: number or null`

      Number of distinct Claude Design sessions. Approximate (typical error <2%) in date-range mode. Null on aggregated rows where a distinct count cannot be computed.

    - `message_count: number`

      Number of messages sent in Claude Design sessions.

  - `distinct_user_count: number or null`

    Number of distinct active users represented by this row. Only set for grouped rollups (`group_by[]`); null for per-user rows. In date-range mode, recomputed as an exact distinct count of the group's active members over the requested window, never a sum of per-day values.

  - `office_metrics: BetaAnalyticsOfficeMetrics`

    Office Agent activity metrics for a single user on a given day, broken out by Office product.

    - `excel: BetaAnalyticsOfficeProductMetrics`

      Office Agent activity metrics for a single user on a given day within one Office product.

      - `connectors_used_count: number`

        Number of MCP connector invocations.

      - `distinct_connectors_used_count: number or null`

        Number of distinct MCP connectors used. Approximate (typical error <2%) in date-range mode. Null on aggregated rows where a distinct count cannot be computed.

      - `distinct_session_count: number or null`

        Number of distinct Office Agent sessions. Approximate (typical error <2%) in date-range mode. Null on aggregated rows where a distinct count cannot be computed.

      - `distinct_skills_used_count: number or null`

        Number of distinct skills used. Approximate (typical error <2%) in date-range mode. Null on aggregated rows where a distinct count cannot be computed.

      - `message_count: number`

        Number of messages sent.

      - `skills_used_count: number`

        Number of skill invocations.

    - `outlook: BetaAnalyticsOfficeProductMetrics`

      Office Agent activity metrics for a single user on a given day within one Office product.

    - `powerpoint: BetaAnalyticsOfficeProductMetrics`

      Office Agent activity metrics for a single user on a given day within one Office product.

    - `word: BetaAnalyticsOfficeProductMetrics`

      Office Agent activity metrics for a single user on a given day within one Office product.

  - `science_metrics: BetaAnalyticsScienceMetrics`

    Claude Science activity metrics for a single user on a given day.

    - `delegation_count: number`

      Number of delegations (handoffs to a specialized agent) in Claude Science sessions.

    - `distinct_session_count: number or null`

      Number of distinct Claude Science sessions. Approximate (typical error <2%) in date-range mode. Null on aggregated rows where a distinct count cannot be computed.

    - `message_count: number`

      Number of messages sent in Claude Science sessions.

    - `remote_compute_job_count: number`

      Number of remote compute jobs launched from Claude Science sessions.

    - `skills_used_count: number`

      Total number of skill invocations in Claude Science sessions.

  - `user: BetaAnalyticsUser or null`

    The user this row describes. Null on rows aggregated across users.

    - `type: "user"`

      Object type. Always `user`.

      default: user

    - `id: string`

      Tagged user identifier (e.g. `user_...`).

    - `email_address: string`

      Email address of the user.

  - `web_search_count: number`

    Number of web searches performed.

  - `chat_cowork_unified_metrics: optional BetaAnalyticsChatCoworkUnifiedMetrics or null`

    Activity recorded while the member had Chat and Cowork unified (Cowork's features inside claude.ai chat) turned on, split into `chat` (chat activity) and `sessions` (Cowork activity). Omitted from the response where Chat and Cowork unified is not available.

    - `chat: BetaAnalyticsChatCoworkUnifiedChatMetrics`

      Chat activity recorded while members had Chat and Cowork unified turned on.

      - `connectors_used_count: number`

        Same measure as `chat_metrics.connectors_used_count`, for activity recorded while members had Chat and Cowork unified turned on.

      - `distinct_artifacts_created_count: number`

        Same measure as `chat_metrics.distinct_artifacts_created_count`, for activity recorded while members had Chat and Cowork unified turned on. Exact in date-range mode: a creation belongs to exactly one day, so the per-day counts never overlap and their sum over the window is the exact count of distinct creations in it.

      - `distinct_connectors_used_count: number or null`

        Same measure as `chat_metrics.distinct_connectors_used_count`, for activity recorded while members had Chat and Cowork unified turned on. Approximate (typical error <2%) in date-range mode. Null on aggregated rows where a distinct count cannot be computed.

      - `distinct_conversation_count: number or null`

        Number of distinct chat conversations the user participated in while they had Chat and Cowork unified turned on. A chat can be left out on a day when all its messages count in `sessions.message_count`. Approximate (typical error <2%) in date-range mode. Null on aggregated rows where a distinct count cannot be computed.

      - `distinct_files_uploaded_count: number or null`

        Number of distinct files linked to the user while they had Chat and Cowork unified turned on, such as files they upload and images Claude's tools return while it works. Unlike `chat_metrics.distinct_files_uploaded_count`, it often includes files Claude delivers to them in Chat. Long text pasted into Chat usually counts as one file. Approximate (typical error <2%) in date-range mode. Null on aggregated rows where a distinct count cannot be computed.

      - `distinct_projects_created_count: number`

        Same measure as `chat_metrics.distinct_projects_created_count`, for activity recorded while members had Chat and Cowork unified turned on. Exact in date-range mode: a creation belongs to exactly one day, so the per-day counts never overlap and their sum over the window is the exact count of distinct creations in it.

      - `distinct_projects_used_count: number or null`

        Same measure as `chat_metrics.distinct_projects_used_count`, for activity recorded while members had Chat and Cowork unified turned on. Approximate (typical error <2%) in date-range mode. Null on aggregated rows where a distinct count cannot be computed.

      - `distinct_shared_artifacts_viewed_count: number or null`

        Always null: shared-artifact views are not currently measured.

      - `distinct_skills_used_count: number or null`

        Same measure as `chat_metrics.distinct_skills_used_count`, for activity recorded while members had Chat and Cowork unified turned on. Approximate (typical error <2%) in date-range mode. Null on aggregated rows where a distinct count cannot be computed.

      - `message_count: number`

        Number of chat messages sent while members had Chat and Cowork unified turned on. A chat can start counting as a Cowork session, for example when Claude runs code or edits a file in it. Later messages in that chat can then count in `sessions.message_count` instead of here, so this count is not directly comparable with `chat_metrics.message_count`.

      - `shared_conversations_viewed_count: number`

        Same measure as `chat_metrics.shared_conversations_viewed_count`, for activity recorded while members had Chat and Cowork unified turned on.

      - `thinking_message_count: number`

        Number of chat messages that used extended thinking while members had Chat and Cowork unified turned on. It leaves out messages that count in `sessions.message_count`, and `sessions` has no thinking count.

    - `sessions: BetaAnalyticsChatCoworkUnifiedSessionsMetrics`

      Cowork session activity recorded while members had Chat and Cowork unified turned on.

      - `action_count: number`

        Same measure as `cowork_metrics.action_count`, for activity recorded while members had Chat and Cowork unified turned on.

      - `artifacts_created_count: number`

        Same measure as `cowork_metrics.artifacts_created_count`, for activity recorded while members had Chat and Cowork unified turned on. Exact in date-range mode: a creation belongs to exactly one day, so the per-day counts never overlap and their sum over the window is the exact count of distinct creations in it.

      - `connectors_used_count: number`

        Same measure as `cowork_metrics.connectors_used_count`, for activity recorded while members had Chat and Cowork unified turned on.

      - `dispatch_turn_count: number`

        Same measure as `cowork_metrics.dispatch_turn_count`, for activity recorded while members had Chat and Cowork unified turned on.

      - `distinct_connectors_used_count: number or null`

        Same measure as `cowork_metrics.distinct_connectors_used_count`, for activity recorded while members had Chat and Cowork unified turned on. Approximate (typical error <2%) in date-range mode. Null on aggregated rows where a distinct count cannot be computed.

      - `distinct_plugins_used_count: number or null`

        Same measure as `cowork_metrics.distinct_plugins_used_count`, for activity recorded while members had Chat and Cowork unified turned on. Approximate (typical error <2%) in date-range mode. Null on aggregated rows where a distinct count cannot be computed.

      - `distinct_session_count: number or null`

        Same measure as `cowork_metrics.distinct_session_count`, for activity recorded while members had Chat and Cowork unified turned on. Approximate (typical error <2%) in date-range mode. Null on aggregated rows where a distinct count cannot be computed.

      - `distinct_skills_used_count: number or null`

        Same measure as `cowork_metrics.distinct_skills_used_count`, for activity recorded while members had Chat and Cowork unified turned on. Approximate (typical error <2%) in date-range mode. Null on aggregated rows where a distinct count cannot be computed.

      - `edit_tool_count: number or null`

        Same measure as `cowork_metrics.edit_tool_count`, for activity recorded while members had Chat and Cowork unified turned on.

      - `file_edit_count: number or null`

        Same measure as `cowork_metrics.file_edit_count`, for activity recorded while members had Chat and Cowork unified turned on.

      - `message_count: number`

        Same measure as `cowork_metrics.message_count`, for activity recorded while members had Chat and Cowork unified turned on.

      - `multi_edit_tool_count: number or null`

        Same measure as `cowork_metrics.multi_edit_tool_count`, for activity recorded while members had Chat and Cowork unified turned on. Claude no longer has a multi-edit tool, so expect 0 when not null; each edit is now a separate Edit tool call, counted in `edit_tool_count` and `file_edit_count`.

      - `notebook_edit_tool_count: number or null`

        Same measure as `cowork_metrics.notebook_edit_tool_count`, for activity recorded while members had Chat and Cowork unified turned on.

      - `plugins_used_count: number or null`

        Same measure as `cowork_metrics.plugins_used_count`, for activity recorded while members had Chat and Cowork unified turned on.

      - `sessions_with_file_edits_count: number or null`

        Same measure as `cowork_metrics.sessions_with_file_edits_count`, for activity recorded while members had Chat and Cowork unified turned on. Approximate (typical error <2%) in date-range mode. Null on aggregated rows where a distinct count cannot be computed.

      - `skills_used_count: number`

        Same measure as `cowork_metrics.skills_used_count`, for activity recorded while members had Chat and Cowork unified turned on.

      - `write_tool_count: number or null`

        Same measure as `cowork_metrics.write_tool_count`, for activity recorded while members had Chat and Cowork unified turned on.

  - `claude_tag_metrics: optional BetaAnalyticsClaudeTagMetrics or null`

    Claude Tag activity in Slack by a user who has linked a Claude account. Activity by Slack users who have not linked an account appears only in the `/summaries` Claude Tag counts, so these rows do not add up to those counts. Omitted from the response on deployments that do not offer Claude Tag reporting.

    - `active_day_count: number or null`

      1 on a day the user was active in Claude Tag in Slack, otherwise 0. Summed over the window in date-range mode, so it is the number of active days; on grouped rows, the total of each member's active days. Null when Claude Tag data cannot be read for the request. Otherwise, 0 on a row filtered by project, and null on any other row when no covered day was measured.

    - `active_message_count: number or null`

      Number of the user's Slack messages that made them active: @-mentions, direct messages, group direct message asks, and thread posts Claude answered. Other messages are not counted. Null when Claude Tag data cannot be read for the request. Otherwise, 0 on a row filtered by project, and null on any other row when no covered day was measured.

  - `last_activity_date: optional string or null`

    Most recent UTC day (YYYY-MM-DD) within the requested window on which the user had any counted activity. In single-day mode it equals the requested `date`. In date-range rollup mode it is the latest active day from `starting_date` (inclusive) to `ending_date` (exclusive), and never a day earlier than the window start.

    On filtered requests (`filter[]`), only days matching the filter count: with `filter[]=rbac_group_id:{id}` it is the last day the user was active while a member of that group, consistent with the row's other metrics. On grouped (`group_by[]`) rows, it is the latest day any member of the group was active (the requested `date` in single-day mode). Omitted from the response while last-activity reporting is not enabled for this organization.

    format: date

  - `rbac_group_id: optional string or null`

    Tagged RBAC group identifier (`rbac_group_...`), matching the spend-limits API spelling. Present only when the request grouped by `rbac_group_id`.

  - `rbac_group_name: optional string or null`

    Resolved RBAC group display name, alongside `rbac_group_id` when name resolution is available. Null if the group has been deleted or its name could not be resolved; `rbac_group_id` remains the stable key.

- `next_page: string or null`

  Opaque cursor for the next page, or null if there are no more results.
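
One way to follow the cursor is to pass each response's `next_page` back as `page` until it is null. In this sketch, `fetch_all_user_pages` is a hypothetical helper. It assumes that the original query parameters are repeated on every request and that the cursor string contains no escaped quotes.

```bash
# fetch_all_user_pages is a hypothetical helper, not part of any SDK.
# Usage: fetch_all_user_pages DATE
# Prints each page's JSON body in order.
fetch_all_user_pages() {
  local day="$1" cursor="" body=""
  while :; do
    # Assumption: the original parameters are resent alongside `page`.
    set -- --data-urlencode "date=$day"
    if [ -n "$cursor" ]; then
      set -- "$@" --data-urlencode "page=$cursor"
    fi
    # -f makes curl exit non-zero on HTTP errors such as 400.
    body=$(curl -sSf -G https://api.anthropic.com/v1/organizations/analytics/users \
      -H 'anthropic-version: 2026-10-21' \
      -H "Authorization: Bearer $ANTHROPIC_API_KEY" \
      "$@") || return 1
    printf '%s\n' "$body"
    # A null next_page does not match the quoted pattern, so cursor is empty.
    # Assumption: the cursor contains no escaped quotes.
    cursor=$(printf '%s\n' "$body" | sed -n 's/.*"next_page": *"\([^"]*\)".*/\1/p')
    [ -n "$cursor" ] || break
  done
}
```

The `sed` extraction keeps the sketch free of extra tools. Where `jq` is installed, `jq -r '.next_page // empty'` is the more robust way to read the cursor.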

#### Example

```bash
curl https://api.anthropic.com/v1/organizations/analytics/users \
    -H 'anthropic-version: 2026-10-21' \
    -H "Authorization: Bearer $ANTHROPIC_API_KEY"
```

##### Response (200)

```json
{
  "data": [
    {
      "chat_metrics": {
        "connectors_used_count": 0,
        "distinct_artifacts_created_count": 0,
        "distinct_connectors_used_count": 0,
        "distinct_conversation_count": 0,
        "distinct_files_uploaded_count": 0,
        "distinct_projects_created_count": 0,
        "distinct_projects_used_count": 0,
        "distinct_shared_artifacts_viewed_count": 0,
        "distinct_skills_used_count": 0,
        "message_count": 0,
        "shared_conversations_viewed_count": 0,
        "thinking_message_count": 0
      },
      "claude_apps_tagged_request_count": 0,
      "claude_code_metrics": {
        "core_metrics": {
          "artifacts_created_count": 0,
          "commit_count": 0,
          "distinct_session_count": 0,
          "lines_of_code": {
            "added_count": 0,
            "removed_count": 0
          },
          "pull_request_count": 0
        },
        "tool_actions": {
          "edit_tool": {
            "accepted_count": 0,
            "rejected_count": 0
          },
          "multi_edit_tool": {
            "accepted_count": 0,
            "rejected_count": 0
          },
          "notebook_edit_tool": {
            "accepted_count": 0,
            "rejected_count": 0
          },
          "write_tool": {
            "accepted_count": 0,
            "rejected_count": 0
          }
        }
      },
      "connector_file_download_count": 0,
      "connector_file_upload_count": 0,
      "cowork_metrics": {
        "action_count": 0,
        "artifacts_created_count": 0,
        "connectors_used_count": 0,
        "dispatch_turn_count": 0,
        "distinct_connectors_used_count": 0,
        "distinct_plugins_used_count": 0,
        "distinct_session_count": 0,
        "distinct_skills_used_count": 0,
        "edit_tool_count": 0,
        "file_edit_count": 0,
        "message_count": 0,
        "multi_edit_tool_count": 0,
        "notebook_edit_tool_count": 0,
        "plugins_used_count": 0,
        "sessions_with_file_edits_count": 0,
        "skills_used_count": 0,
        "write_tool_count": 0
      },
      "design_metrics": {
        "distinct_projects_created_count": 0,
        "distinct_projects_used_count": 0,
        "distinct_session_count": 0,
        "message_count": 0
      },
      "distinct_user_count": 0,
      "office_metrics": {
        "excel": {
          "connectors_used_count": 0,
          "distinct_connectors_used_count": 0,
          "distinct_session_count": 0,
          "distinct_skills_used_count": 0,
          "message_count": 0,
          "skills_used_count": 0
        },
        "outlook": {
          "connectors_used_count": 0,
          "distinct_connectors_used_count": 0,
          "distinct_session_count": 0,
          "distinct_skills_used_count": 0,
          "message_count": 0,
          "skills_used_count": 0
        },
        "powerpoint": {
          "connectors_used_count": 0,
          "distinct_connectors_used_count": 0,
          "distinct_session_count": 0,
          "distinct_skills_used_count": 0,
          "message_count": 0,
          "skills_used_count": 0
        },
        "word": {
          "connectors_used_count": 0,
          "distinct_connectors_used_count": 0,
          "distinct_session_count": 0,
          "distinct_skills_used_count": 0,
          "message_count": 0,
          "skills_used_count": 0
        }
      },
      "science_metrics": {
        "delegation_count": 0,
        "distinct_session_count": 0,
        "message_count": 0,
        "remote_compute_job_count": 0,
        "skills_used_count": 0
      },
      "user": {
        "id": "id",
        "email_address": "email_address",
        "type": "user"
      },
      "web_search_count": 0,
      "chat_cowork_unified_metrics": {
        "chat": {
          "connectors_used_count": 0,
          "distinct_artifacts_created_count": 0,
          "distinct_connectors_used_count": 0,
          "distinct_conversation_count": 0,
          "distinct_files_uploaded_count": 0,
          "distinct_projects_created_count": 0,
          "distinct_projects_used_count": 0,
          "distinct_shared_artifacts_viewed_count": 0,
          "distinct_skills_used_count": 0,
          "message_count": 0,
          "shared_conversations_viewed_count": 0,
          "thinking_message_count": 0
        },
        "sessions": {
          "action_count": 0,
          "artifacts_created_count": 0,
          "connectors_used_count": 0,
          "dispatch_turn_count": 0,
          "distinct_connectors_used_count": 0,
          "distinct_plugins_used_count": 0,
          "distinct_session_count": 0,
          "distinct_skills_used_count": 0,
          "edit_tool_count": 0,
          "file_edit_count": 0,
          "message_count": 0,
          "multi_edit_tool_count": 0,
          "notebook_edit_tool_count": 0,
          "plugins_used_count": 0,
          "sessions_with_file_edits_count": 0,
          "skills_used_count": 0,
          "write_tool_count": 0
        }
      },
      "claude_tag_metrics": {
        "active_day_count": 0,
        "active_message_count": 0
      },
      "last_activity_date": "2019-12-27",
      "rbac_group_id": "rbac_group_id",
      "rbac_group_name": "rbac_group_name"
    }
  ],
  "next_page": "next_page"
}
```

## Analytics › Apps › Chat › Projects

### Get Chat Project Usage

**GET** `/v1/organizations/analytics/apps/chat/projects`

Get per-project activity for a given day or date range, with cursor-based pagination.

Returns activity metrics for each project in the organization, sorted by
project ID. Use `group_by[]` to break projects out per member or per RBAC
group, and `filter[]` to scope results; the parameter descriptions list the
supported dimensions. Available to organizations on a Claude Enterprise
plan. Requires an API key with the `read:analytics` scope.
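
As a minimal sketch of grouping, the function below requests one row per project and RBAC group for a single day. The function name is hypothetical; the URL, headers, and parameters come from this page.

```bash
# Hypothetical helper. $1: UTC day in YYYY-MM-DD format.
# order and order_by are left out because they return 400 alongside group_by[].
chat_projects_by_group() {
  curl --get --globoff \
    https://api.anthropic.com/v1/organizations/analytics/apps/chat/projects \
    -H 'anthropic-version: 2026-10-21' \
    -H "Authorization: Bearer $ANTHROPIC_API_KEY" \
    --data-urlencode "date=$1" \
    --data-urlencode 'group_by[]=rbac_group_id'
}

# Usage: chat_projects_by_group 2026-02-01
```

A member who held two groups that day is attributed to both, so these rows are not meant to be added up to recover a project total.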

#### Query parameters

- `date: optional string`

  UTC date in YYYY-MM-DD format. The day to get project activity for. Data is typically available with a 1-day lag (varies by query; the error for a too-recent date names the latest available day) and may be revised by a few percent over the following days. No earlier than 2026-01-01.

  format: date

- `ending_date: optional string`

  UTC date in YYYY-MM-DD format. End of the date range (exclusive); only valid with `starting_date`, and at most 366 days after it. Data is typically available with a 1-day lag (varies by query; the error for a too-recent date names the latest available day), so this can be at most today. Defaults to today when omitted; the default is resolved once, when the first page is served, and reused for the rest of the pagination sequence.

  format: date

- `"filter[]": optional array of string`

  Filters as `dimension:value`, e.g. `filter[]=rbac_group_id:{id}`. Repeated filters on the same dimension combine with OR; filters on different dimensions combine with AND. Supported dimensions on this endpoint: `project_id`, `rbac_group_id`, `user_id`. An unsupported dimension returns 400. At most 100 entries.

  Value forms: `project_id` takes a tagged project ID (`claude_proj_...`). `rbac_group_id` takes the tagged ID (`rbac_group_...`, as emitted in responses and by the spend-limits API) or a bare group UUID, and matches users who held the group at any point during each covered UTC day (time-of-usage attribution). `user_id` takes a tagged user ID (`user_...`), as emitted in responses.

  maxItems: 100

- `"group_by[]": optional array of BetaAnalyticsProjectGroupBy`

  Dimensions to break results out by (e.g. `group_by[]=user_id`). Supported on this endpoint: `rbac_group_id`, `user_id`. Grouped rows carry the requested dimension values as additional fields and paginate like ungrouped responses via `next_page`; an unsupported dimension returns 400. `rbac_group_id` attributes a user to every group they held at any point during each covered UTC day, so grouped rows are not an exclusive partition and can sum above org-level totals. At most 100 entries.

  maxItems: 100

  - `"rbac_group_id"`

  - `"user_id"`

- `limit: optional number`

  Number of results per page (1-1000, default 100).

  minimum: 1, maximum: 1000

- `order: optional BetaAnalyticsOrder`

  Sort direction: `asc` or `desc`. Defaults to `asc` for the endpoint's sort column and to `desc` when `order_by` names a metric (a top-N ranking). Applies to `order_by`, or to the endpoint's default sort field when `order_by` is omitted.

  - `"asc"`

  - `"desc"`

- `order_by: optional string`

  Sort field. Supported on this endpoint: `project_id` (the default). An unsupported value returns 400. Sending `order_by`, or `order` without `order_by`, returns 400 if the request also has `group_by[]` or a filter on `rbac_group_id` or `user_id`.

- `page: optional string`

  Opaque cursor from a previous response's `next_page` field.

- `starting_date: optional string`

  UTC date in YYYY-MM-DD format. Start of a date range (inclusive). Use either `date` or `starting_date`, not both. Enables rollup mode: one row per entity, aggregated over the whole range. Addable counters are summed across days. A distinct count is never summed where summing could double-count; its range value is recomputed exactly over the window, approximated (typical error under 2%), or null. Creation-event counts, whose per-day values cannot overlap, are a per-day sum that is itself exact. Each field's own description says which rule applies. Data is typically available with a 1-day lag (varies by query; the error for a too-recent date names the latest available day) and may be revised by a few percent over the following days. No earlier than 2026-01-01.

  format: date
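
The range and filter rules above can be combined as in this minimal sketch, which rolls up one project's activity from either of two users over a date range. The function name and the IDs in the usage line are hypothetical placeholders.

```bash
# Hypothetical helper.
# $1: starting_date (inclusive)  $2: ending_date (exclusive)
# $3: project ID                 $4, $5: user IDs
# The filters read as: project_id = $3 AND (user_id = $4 OR user_id = $5).
chat_project_rollup() {
  curl --get --globoff \
    https://api.anthropic.com/v1/organizations/analytics/apps/chat/projects \
    -H 'anthropic-version: 2026-10-21' \
    -H "Authorization: Bearer $ANTHROPIC_API_KEY" \
    --data-urlencode "starting_date=$1" \
    --data-urlencode "ending_date=$2" \
    --data-urlencode "filter[]=project_id:$3" \
    --data-urlencode "filter[]=user_id:$4" \
    --data-urlencode "filter[]=user_id:$5"
}

# Usage with placeholder IDs:
# chat_project_rollup 2026-02-01 2026-03-01 claude_proj_EXAMPLE user_A user_B
```

Because `ending_date` is exclusive, `2026-02-01` to `2026-03-01` covers exactly the month of February.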

#### Headers

- `"anthropic-version": optional string`

  The version of the Claude API you want to use.

  Read more about versioning and our version history [here](https://platform.claude.com/docs/en/api/versioning?sdk=http).

#### Returns

- `data: array of BetaAnalyticsProjectActivity`

  - `created_at: string or null`

    Project creation timestamp in RFC 3339 format. Null if the project was deleted before attribution was recorded.

    format: date-time

  - `created_by: BetaAnalyticsUser or null`

    User who created the project. Null if the project was deleted before attribution was recorded, or if the creator's account no longer exists.

    - `type: "user"`

      Object type. Always `user`.

      default: user

    - `id: string`

      Tagged user identifier (e.g. `user_...`).

    - `email_address: string`

      Email address of the user.

  - `distinct_conversation_count: number or null`

    Number of distinct conversations in the project. Null on aggregated rows where a distinct count cannot be computed.

  - `distinct_user_count: number`

    Number of distinct users who used the project on the requested day. In date-range mode, recomputed as an exact distinct count over the requested window, never a sum of per-day values.

  - `message_count: number`

    Number of messages sent in the project on the requested day.

  - `project_id: string`

    Tagged project identifier (e.g. `claude_proj_...`).

  - `project_name: string`

    Name of the project.

  - `rbac_group_id: optional string or null`

    Tagged RBAC group identifier (`rbac_group_...`), matching the spend-limits API spelling. Present only when the request grouped by `rbac_group_id`.

  - `rbac_group_name: optional string or null`

    Resolved RBAC group display name, alongside `rbac_group_id` when name resolution is available. Null if the group has been deleted or its name could not be resolved; `rbac_group_id` remains the stable key.

  - `user_id: optional string or null`

    Tagged user identifier (e.g. `user_...`). Present only when the request grouped by `user_id`.

- `next_page: string or null`

  Opaque cursor for the next page, or null if there are no more results.
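
A minimal pagination sketch: pass each response's `next_page` back as `page` until it is null. The function name is hypothetical. It assumes the original query parameters are resent with every page and that the cursor contains no escaped quote characters, so `sed` can extract it.

```bash
# Hypothetical helper. Prints every response page for the UTC day in $1.
list_chat_projects() {
  day=$1
  cursor=
  while :; do
    # Assumption: date and limit are resent on every page.
    # The page parameter is added only once a cursor is known.
    body=$(curl --silent --show-error --fail --get \
      https://api.anthropic.com/v1/organizations/analytics/apps/chat/projects \
      -H 'anthropic-version: 2026-10-21' \
      -H "Authorization: Bearer $ANTHROPIC_API_KEY" \
      --data-urlencode "date=$day" \
      --data-urlencode 'limit=1000' \
      ${cursor:+--data-urlencode "page=$cursor"}) || return 1
    printf '%s\n' "$body"
    # Assumption: no escaped quotes in the cursor. A null value yields an empty string.
    cursor=$(printf '%s\n' "$body" | sed -n 's/.*"next_page": *"\([^"]*\)".*/\1/p')
    [ -n "$cursor" ] || break
  done
}

# Usage: list_chat_projects 2026-02-01
```

A JSON parser would be more robust than `sed` in production code; the cursor itself is passed through unchanged because it is opaque.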

#### Example

```bash
curl https://api.anthropic.com/v1/organizations/analytics/apps/chat/projects \
    -H 'anthropic-version: 2026-10-21' \
    -H "Authorization: Bearer $ANTHROPIC_API_KEY"
```

##### Response (200)

```json
{
  "data": [
    {
      "created_at": "2019-12-27T18:11:19.117Z",
      "created_by": {
        "id": "id",
        "email_address": "email_address",
        "type": "user"
      },
      "distinct_conversation_count": 0,
      "distinct_user_count": 0,
      "message_count": 0,
      "project_id": "project_id",
      "project_name": "project_name",
      "rbac_group_id": "rbac_group_id",
      "rbac_group_name": "rbac_group_name",
      "user_id": "user_id"
    }
  ],
  "next_page": "next_page"
}
```

## Analytics › Projects

### Get Project Usage

**GET** `/v1/organizations/analytics/projects`

Get per-project activity for a given day or date range, with cursor-based pagination.

Returns activity metrics for each project in the new projects experience,
sorted by project ID. Classic projects are reported by
`/apps/chat/projects` instead. Use `group_by[]` to break projects out per
member or per RBAC group, and `filter[]` to scope results; the parameter
descriptions list the supported dimensions. Available to organizations on
a Claude Enterprise plan. Requires an API key with the `read:analytics`
scope.
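
Since the two kinds of project are reported by different endpoints, a caller holding only a project ID has to pick one. This minimal sketch assumes the documented ID prefixes (`chan_...` and `claude_proj_...`) are enough to tell them apart; both function names are hypothetical.

```bash
# Hypothetical helper. Maps a tagged project ID to the endpoint that reports it.
# Assumption: the ID prefix identifies the kind of project.
project_endpoint() {
  case $1 in
    chan_*) echo /v1/organizations/analytics/projects ;;
    claude_proj_*) echo /v1/organizations/analytics/apps/chat/projects ;;
    *) echo "unrecognized project ID: $1" >&2; return 1 ;;
  esac
}

# Hypothetical helper. $1: project ID  $2: UTC day
project_activity() {
  path=$(project_endpoint "$1") || return 1
  curl --get --globoff "https://api.anthropic.com$path" \
    -H 'anthropic-version: 2026-10-21' \
    -H "Authorization: Bearer $ANTHROPIC_API_KEY" \
    --data-urlencode "date=$2" \
    --data-urlencode "filter[]=project_id:$1"
}

# Usage with a placeholder ID: project_activity chan_EXAMPLE 2026-02-01
```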

#### Query parameters

- `date: optional string`

  UTC date in YYYY-MM-DD format. The day to get project activity for. Data is typically available with a 1-day lag (varies by query; the error for a too-recent date names the latest available day) and may be revised by a few percent over the following days. No earlier than 2026-01-01.

  format: date

- `ending_date: optional string`

  UTC date in YYYY-MM-DD format. End of the date range (exclusive); only valid with `starting_date`, and at most 366 days after it. Data is typically available with a 1-day lag (varies by query; the error for a too-recent date names the latest available day), so this can be at most today. Defaults to today when omitted; the default is resolved once, when the first page is served, and reused for the rest of the pagination sequence.

  format: date

- `"filter[]": optional array of string`

  Filters as `dimension:value`, e.g. `filter[]=rbac_group_id:{id}`. Repeated filters on the same dimension combine with OR; filters on different dimensions combine with AND. Supported dimensions on this endpoint: `project_id`, `rbac_group_id`, `user_id`. An unsupported dimension returns 400. At most 100 entries.

  Value forms: `project_id` takes a tagged project ID (`chan_...`). `rbac_group_id` takes the tagged ID (`rbac_group_...`, as emitted in responses and by the spend-limits API) or a bare group UUID, and matches users who held the group at any point during each covered UTC day (time-of-usage attribution). `user_id` takes a tagged user ID (`user_...`), as emitted in responses.

  maxItems: 100

- `"group_by[]": optional array of BetaAnalyticsSessionProjectGroupBy`

  Dimensions to break results out by (e.g. `group_by[]=user_id`). Supported on this endpoint: `rbac_group_id`, `user_id`. Grouped rows carry the requested dimension values as additional fields and paginate like ungrouped responses via `next_page`; an unsupported dimension returns 400. `rbac_group_id` attributes a user to every group they held at any point during each covered UTC day, so grouped rows are not an exclusive partition and can sum above org-level totals. At most 100 entries.

  maxItems: 100

  - `"rbac_group_id"`

  - `"user_id"`

- `limit: optional number`

  Number of results per page (1-1000, default 100).

  minimum: 1, maximum: 1000

- `order: optional BetaAnalyticsOrder`

  Sort direction: `asc` or `desc`. Defaults to `asc` for the endpoint's sort column and to `desc` when `order_by` names a metric (a top-N ranking). Applies to `order_by`, or to the endpoint's default sort field when `order_by` is omitted.

  - `"asc"`

  - `"desc"`

- `order_by: optional string`

  Sort field. Supported on this endpoint: `project_id`, `attributed_list_price`, `estimated_overage_spend`. An unsupported value returns 400. The default is `project_id`. Sending it, or `order` without `order_by`, returns 400 if the request also has `group_by[]` or a filter on `rbac_group_id` or `user_id`. `attributed_list_price` and `estimated_overage_spend` can be used only with `starting_date`.

- `page: optional string`

  Opaque cursor from a previous response's `next_page` field.

- `starting_date: optional string`

  UTC date in YYYY-MM-DD format. Start of a date range (inclusive). Use either `date` or `starting_date`, not both. Enables rollup mode: one row per entity, aggregated over the whole range. Addable counters are summed across days. A distinct count is never summed where summing could double-count; its range value is recomputed exactly over the window, approximated (typical error under 2%), or null. Creation-event counts, whose per-day values cannot overlap, are a per-day sum that is itself exact. Each field's own description says which rule applies. Data is typically available with a 1-day lag (varies by query; the error for a too-recent date names the latest available day) and may be revised by a few percent over the following days. No earlier than 2026-01-01.

  format: date
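
The sorting rules above allow a top-N ranking. This minimal sketch asks for the projects with the highest estimated overage spend over a date range; the function name is hypothetical.

```bash
# Hypothetical helper.
# $1: starting_date (inclusive)  $2: ending_date (exclusive)  $3: number of rows
# Sorting by spend requires starting_date and rules out group_by[] as well as
# rbac_group_id and user_id filters. order is omitted: metrics default to desc.
top_projects_by_overage() {
  curl --get \
    https://api.anthropic.com/v1/organizations/analytics/projects \
    -H 'anthropic-version: 2026-10-21' \
    -H "Authorization: Bearer $ANTHROPIC_API_KEY" \
    --data-urlencode "starting_date=$1" \
    --data-urlencode "ending_date=$2" \
    --data-urlencode 'order_by=estimated_overage_spend' \
    --data-urlencode "limit=$3"
}

# Usage: top_projects_by_overage 2026-02-01 2026-03-01 10
```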

#### Headers

- `"anthropic-version": optional string`

  The version of the Claude API you want to use.

  Read more about versioning and our version history [here](https://platform.claude.com/docs/en/api/versioning?sdk=http).

#### Returns

- `data: array of BetaAnalyticsSessionProjectActivity`

  - `attributed_list_price: string or null`

    List-price (rate-card) value of the requests that sessions made in this project, as a decimal string in the minor unit of `currency`. Undiscounted, and does not tie to billed spend. Null under the same conditions as `estimated_overage_spend`.

  - `created_at: string or null`

    Project creation timestamp in RFC 3339 format. Null if no creation was recorded.

    format: date-time

  - `created_by: BetaAnalyticsProjectCreatorActor or null`

    User who created the project. Null if no creation was recorded, or if the creator's account no longer exists.

    - `type: "user_actor"`

      Actor type. Always `user_actor`.

      default: user_actor

    - `email_address: string`

      Email address of the user.

    - `user_id: string`

      Tagged user identifier (e.g. `user_...`).

  - `currency: string or null`

    Currency for this row's monetary fields (`estimated_overage_spend` and `attributed_list_price`), as an uppercase ISO-4217 code. Always "USD" when either amount is populated; null whenever both amounts are null.

  - `distinct_session_count: number or null`

    Number of sessions (the project chat or a thread) that made at least one request to Claude. A failed or cancelled request counts only if its list price is above zero. Null on aggregated rows where a distinct count cannot be computed.

  - `distinct_user_count: number`

    Number of distinct users with activity in the project on the requested day. In date-range mode, recomputed as an exact distinct count over the requested window, never a sum of per-day values. A user has activity if they sent a message, or if a session or routine they started made a request to Claude. A failed or cancelled request counts only if its list price is above zero.

  - `estimated_overage_spend: string or null`

    Estimated overage spend attributed to this project, as a decimal string in the minor unit of `currency` (cents for USD). For each product these sessions billed under, each member's daily post-discount, pre-credit metered overage spend is allocated across that member's projects in proportion to the list price of the requests their sessions made in each. Usage outside a project is not represented. An estimate, not a billing number. Null when spend reporting is not enabled for this organization or spend data is temporarily unavailable. Date-range rollup mode returns the window's sum.

  - `message_count: number`

    Number of messages users sent in the project on the requested day.

  - `project_id: string`

    Tagged project identifier (e.g. `chan_...`).

  - `project_name: string or null`

    Name a member gave the project. Null when there is no name to show: the project has no name, is private, is deleted, or cannot be resolved.

  - `project_status: BetaAnalyticsSessionProjectStatus or null`

    State of the project now, not on the requested day. `active` or `archived`, or null when the project is deleted or cannot be resolved. More values may be added.

    - `"active"`

    - `"archived"`

  - `product: optional string or null`

    Product the project's usage bills under for its whole life, set when the project is created: `claude_code` or `chat_cowork_unified` (Chat and Cowork unified). Omitted when the product is not known. More values may be added. Not a `group_by[]` or `filter[]` dimension here.

  - `rbac_group_id: optional string or null`

    Tagged RBAC group identifier (`rbac_group_...`), matching the spend-limits API spelling. Present only when the request grouped by `rbac_group_id`.

  - `rbac_group_name: optional string or null`

    Resolved RBAC group display name, alongside `rbac_group_id` when name resolution is available. Null if the group has been deleted or its name could not be resolved; `rbac_group_id` remains the stable key.

  - `user_id: optional string or null`

    Tagged user identifier (e.g. `user_...`). Present only when the request grouped by `user_id`.

- `next_page: string or null`

  Opaque cursor for the next page, or null if there are no more results.
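
The proportional allocation behind `estimated_overage_spend` can be sketched for one member, one day, and one product. This illustrates the idea rather than the server's calculation: it assumes the denominator is the member's list price summed over their projects, and the function name, IDs, and amounts are hypothetical.

```bash
# Hypothetical helper. $1: the member's overage spend in cents.
# stdin: one "project_id list_price" line per project.
# Assumption: share = spend * project list price / sum of project list prices.
allocate_overage() {
  awk -v spend="$1" '
    { name[NR] = $1; price[NR] = $2; total += $2 }
    END {
      for (i = 1; i <= NR; i++)
        printf "%s %.2f\n", name[i], (total > 0 ? spend * price[i] / total : 0)
    }'
}

# Placeholder inputs: 200 cents of overage, split 300:100 by list price.
printf '%s\n' 'chan_A 300' 'chan_B 100' | allocate_overage 200
# chan_A 150.00
# chan_B 50.00
```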

#### Example

```bash
curl https://api.anthropic.com/v1/organizations/analytics/projects \
    -H 'anthropic-version: 2026-10-21' \
    -H "Authorization: Bearer $ANTHROPIC_API_KEY"
```

##### Response (200)

```json
{
  "data": [
    {
      "attributed_list_price": "attributed_list_price",
      "created_at": "2019-12-27T18:11:19.117Z",
      "created_by": {
        "email_address": "email_address",
        "type": "user_actor",
        "user_id": "user_id"
      },
      "currency": "currency",
      "distinct_session_count": 0,
      "distinct_user_count": 0,
      "estimated_overage_spend": "estimated_overage_spend",
      "message_count": 0,
      "project_id": "project_id",
      "project_name": "project_name",
      "project_status": "active",
      "product": "product",
      "rbac_group_id": "rbac_group_id",
      "rbac_group_name": "rbac_group_name",
      "user_id": "user_id"
    }
  ],
  "next_page": "next_page"
}
```
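
`attributed_list_price` and `estimated_overage_spend` arrive in minor units and may be null. A minimal display sketch, assuming `currency` is `USD` (100 cents per dollar) and that a JSON null is passed in as the word `null`; the function name and sample amounts are hypothetical.

```bash
# Hypothetical helper. $1: amount in cents, or the word "null".
# Assumption: USD, so the minor unit is 1/100 of the major unit.
format_usd() {
  if [ "$1" = null ]; then
    echo 'not available'  # null means unknown, not zero spend
    return
  fi
  awk -v cents="$1" 'BEGIN { printf "$%.2f\n", cents / 100 }'
}

format_usd 1250  # $12.50
format_usd null  # not available
```

`awk` uses floating point, which is adequate for display; use decimal arithmetic when aggregating amounts.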

## Analytics › Connectors

### Get Connector Usage

**GET** `/v1/organizations/analytics/connectors`

Get per-connector usage for a given day or date range, with cursor-based pagination.

Returns connector usage metrics for the organization, sorted by connector
name. Connector names are normalized across their various sources: for
example, "Atlassian MCP server" and "mcp-atlassian" both appear as
"atlassian". Use `group_by[]` to break usage out per member, per RBAC
group, or per product surface, and `filter[]` to scope results; the
parameter descriptions list the supported dimensions. Available to
organizations on a Claude Enterprise plan. Requires an API key with the
`read:analytics` scope.
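
As a minimal sketch, the function below breaks one connector's usage out per product surface. The function name is hypothetical; the sample name `GitHub MCP` relies on the `connector_name` filter also matching a display name's normalized form.

```bash
# Hypothetical helper. $1: UTC day  $2: connector name (matched case-insensitively)
# --data-urlencode percent-encodes the value, so names with spaces are safe.
connector_usage_by_product() {
  curl --get --globoff \
    https://api.anthropic.com/v1/organizations/analytics/connectors \
    -H 'anthropic-version: 2026-10-21' \
    -H "Authorization: Bearer $ANTHROPIC_API_KEY" \
    --data-urlencode "date=$1" \
    --data-urlencode "filter[]=connector_name:$2" \
    --data-urlencode 'group_by[]=product'
}

# Usage: connector_usage_by_product 2026-06-15 'GitHub MCP'
```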

#### Query parameters

- `date: optional string`

  UTC date in YYYY-MM-DD format. The day to get connector usage for. Data is typically available with a 1-day lag (varies by query; the error for a too-recent date names the latest available day) and may be revised by a few percent over the following days. No earlier than 2026-01-01.

  format: date

- `ending_date: optional string`

  UTC date in YYYY-MM-DD format. End of the date range (exclusive); only valid with `starting_date`, and at most 366 days after it. Data is typically available with a 1-day lag (varies by query; the error for a too-recent date names the latest available day), so this can be at most today. Defaults to today when omitted; the default is resolved once, when the first page is served, and reused for the rest of the pagination sequence.

  format: date

- `"filter[]": optional array of string`

  Filters as `dimension:value`, e.g. `filter[]=rbac_group_id:{id}`. Repeated filters on the same dimension combine with OR; filters on different dimensions combine with AND. Supported dimensions on this endpoint: `connector_name`, `product`, `rbac_group_id`, `user_id`. An unsupported dimension returns 400. At most 100 entries.

  Value forms: `connector_name` matches case-insensitively; a display name such as 'GitHub MCP' also matches its normalized stored form ('github'), and for rows whose `connector_name` is an opaque connector ID, the connector's display name (`connector_display_name`) also matches. `product` is one of `chat_cowork_unified`, `chat`, `claude_code`, `cowork`, or `office_agent`; `chat_cowork_unified` is accepted only where Chat and Cowork unified is available. `rbac_group_id` takes the tagged ID (`rbac_group_...`, as emitted in responses and by the spend-limits API) or a bare group UUID, and matches users who held the group at any point during each covered UTC day (time-of-usage attribution). `user_id` takes a tagged user ID (`user_...`), as emitted in responses.

  maxItems: 100

- `"group_by[]": optional array of BetaAnalyticsConnectorGroupBy`

  Dimensions to break results out by (e.g. `group_by[]=user_id`). Supported on this endpoint: `product`, `rbac_group_id`, `user_id`. Grouped rows carry the requested dimension values as additional fields and paginate like ungrouped responses via `next_page`; an unsupported dimension returns 400. `rbac_group_id` attributes a user to every group they held at any point during each covered UTC day, so grouped rows are not an exclusive partition and can sum above org-level totals. At most 100 entries.

  maxItems: 100

  - `"product"`

  - `"rbac_group_id"`

  - `"user_id"`

- `limit: optional number`

  Number of results per page (1-1000, default 100).

  minimum: 1, maximum: 1000

- `order: optional BetaAnalyticsOrder`

  Sort direction: `asc` or `desc`. Defaults to `asc` for the endpoint's sort column and to `desc` when `order_by` names a metric (a top-N ranking). Applies to `order_by`, or to the endpoint's default sort field when `order_by` is omitted.

  - `"asc"`

  - `"desc"`

- `order_by: optional string`

  Sort field. Supported on this endpoint: `connector_name`, `distinct_user_count`, `read_call_count`, `unclassified_call_count`, `write_call_count`. An unsupported value returns 400. The default is `connector_name`. Sending it, or `order` without `order_by`, returns 400 if the request also has `group_by[]` or a filter on `product`, `rbac_group_id`, or `user_id`. `read_call_count`, `write_call_count`, and `unclassified_call_count` return 400 when the requested dates include a day before 2026-05-29.

- `page: optional string`

  Opaque cursor from a previous response's `next_page` field.

- `starting_date: optional string`

  UTC date in YYYY-MM-DD format. Start of a date range (inclusive). Use either `date` or `starting_date`, not both. Enables rollup mode: one row per entity, aggregated over the whole range. Addable counters are summed across days. A distinct count is never summed where summing could double-count; its range value is recomputed exactly over the window, approximated (typical error under 2%), or null. Creation-event counts, whose per-day values cannot overlap, are a per-day sum that is itself exact. Each field's own description says which rule applies. Data is typically available with a 1-day lag (varies by query; the error for a too-recent date names the latest available day) and may be revised by a few percent over the following days. No earlier than 2026-01-01.

  format: date
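
Ranking by a call count is rejected for ranges that start before 2026-05-29, so a client can check the date first. A minimal sketch that lists the connectors with the most write calls; the function name and the limit of 10 are illustrative assumptions.

```bash
# Hypothetical helper. $1: starting_date (inclusive)  $2: ending_date (exclusive)
top_connectors_by_writes() {
  # Dropping the dashes turns YYYY-MM-DD into an integer that sorts by date.
  if [ "$(printf '%s' "$1" | tr -d '-')" -lt 20260529 ]; then
    echo 'write_call_count cannot be sorted before 2026-05-29' >&2
    return 1
  fi
  # Assumed page size of 10. order is omitted: metrics default to desc.
  curl --get \
    https://api.anthropic.com/v1/organizations/analytics/connectors \
    -H 'anthropic-version: 2026-10-21' \
    -H "Authorization: Bearer $ANTHROPIC_API_KEY" \
    --data-urlencode "starting_date=$1" \
    --data-urlencode "ending_date=$2" \
    --data-urlencode 'order_by=write_call_count' \
    --data-urlencode 'limit=10'
}

# Usage: top_connectors_by_writes 2026-06-02 2026-07-01
```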

#### Headers

- `"anthropic-version": optional string`

  The version of the Claude API you want to use.

  Read more about versioning and our version history [here](https://platform.claude.com/docs/en/api/versioning?sdk=http).

#### Returns

- `data: array of BetaAnalyticsConnectorActivity`

  - `chat_metrics: BetaAnalyticsConnectorChatMetrics`

    Claude.ai activity metrics for a single connector on a given day.

    - `distinct_conversation_connector_used_count: number or null`

      Number of distinct conversations in which the connector was used. Approximate (typical error <2%) in date-range mode. Null on aggregated rows where a distinct count cannot be computed.

  - `claude_code_metrics: BetaAnalyticsConnectorClaudeCodeMetrics`

    Claude Code activity metrics for a single connector on a given day.

    - `distinct_session_connector_used_count: number or null`

      Number of distinct Claude Code sessions in which the connector was used. Approximate (typical error <2%) in date-range mode. Null on aggregated rows where a distinct count cannot be computed.

  - `connector_display_name: string or null`

    Human-readable display name for rows whose `connector_name` is an opaque connector id rather than a readable name, resolved at request time from the organization's connectors (including connectors that have since been removed). `connector_name` remains the row's stable key for sorting and pagination, and `filter[]=connector_name:{value}` also matches these rows by display name. Display names are not unique, and the same connector's claude.ai usage can appear under a separate row with a readable `connector_name`. Null when `connector_name` is already a readable name, when the id cannot be resolved to one of the organization's connectors, or when display-name resolution is not enabled for this organization.

  - `connector_name: string`

    Name of the connector. Some rows carry an opaque connector id here instead of a readable name; `connector_display_name` holds the resolved name for those rows.

  - `cowork_metrics: BetaAnalyticsConnectorCoworkMetrics`

    Cowork activity metrics for a single connector on a given day.

    - `distinct_session_connector_used_count: number or null`

      Number of distinct Cowork sessions in which the connector was used. Approximate (typical error <2%) in date-range mode. Null on aggregated rows where a distinct count cannot be computed.

  - `distinct_user_count: number`

    Number of distinct users who used the connector on the requested day. In date-range mode, recomputed as an exact distinct count over the requested window, never a sum of per-day values.

  - `individual_auth_distinct_user_count: number or null`

    Number of distinct users whose use of this connector on the requested day ran on their own individual credential, connected through their own consent flow. Companion bucket to `managed_auth_distinct_user_count`, which carries the measurement, attribution, and null rules. Users whose requests used no stored credential count in neither bucket.

  - `managed_auth_distinct_user_count: number or null`

    Number of distinct users whose use of this connector on the requested day ran on Enterprise Managed Auth (an organization-managed credential provisioned through the organization's identity provider), read from the token record each request used.

    Null, never 0, when managed-auth reporting is not enabled for the organization; when the value cannot be attributed to the row; when no credentialed requests and no managed-token mint events (a managed credential being provisioned for a user's use of the connector) were observed that day; or when the day predates 2026-07-01, the first day the backing data exists (forward-only data, no backfill).

    When credentialed requests or mint events were observed and attributed, both managed-auth fields populate, reporting 0 for a bucket with no users. The two counts are independent, not a partition: a user whose requests that day used both kinds of credential counts in both. Mint events carry user attribution but not surface attribution, so they count as observed auth activity on `user_id` and `rbac_group_id` cuts (attributed to the user the credential was provisioned for), but never on a cut that references `product` (group or filter).

    When the whole window starts on or after 2026-07-01, date-range rollup mode (`starting_date`/`ending_date`) computes both fields exactly over the window, as distinct users with at least one qualifying day; the null-versus-0 and mint-event rules apply with the window in place of the day. A range starting earlier reports every managed-auth field as null, never a partial-window value.

  - `office_metrics: BetaAnalyticsConnectorOfficeMetrics`

    Office Agent activity metrics for a single connector on a given day, broken out by Office product.

    - `excel: BetaAnalyticsConnectorOfficeProductMetrics`

      Office Agent activity metrics for a single connector on a given day within one Office product.

      - `distinct_session_connector_used_count: number or null`

        Number of distinct Office Agent sessions in which the connector was used. Approximate (typical error <2%) in date-range mode. Null on aggregated rows where a distinct count cannot be computed.

    - `outlook: BetaAnalyticsConnectorOfficeProductMetrics`

      Office Agent activity metrics for a single connector on a given day within one Office product.

    - `powerpoint: BetaAnalyticsConnectorOfficeProductMetrics`

      Office Agent activity metrics for a single connector on a given day within one Office product.

    - `word: BetaAnalyticsConnectorOfficeProductMetrics`

      Office Agent activity metrics for a single connector on a given day within one Office product.

  - `read_call_count: number or null`

    Number of connector tool calls on the requested day whose trusted read-only annotation marked them read-only. Call count, not distinct users. Every call recorded on a classified surface lands in exactly one of `read_call_count`, `write_call_count`, or `unclassified_call_count`, so the three sum to the day's classified calls. Classification is forward-only per surface: claude.ai from 2026-06-01, Claude Code from 2026-05-30, Claude in Office from 2026-05-29, Cowork from 2026-06-02 (calls from Cowork clients predating annotation forwarding land in `unclassified_call_count`).

    Null, never 0, when the value cannot be stated: the read/write split is not enabled for this organization, or the day predates 2026-05-29. For a date-range total, sum the per-day values, but treat a window that extends before 2026-05-29 as null rather than summing only its covered days. Date-range rollup mode (`starting_date`/`ending_date`) applies both rules server-side.

  - `unclassified_call_count: number or null`

    Number of connector tool calls on the requested day with no trusted read-only annotation. The annotation is optional in the MCP spec and is discarded when connector access controls are active, so unclassified calls are common. This field shows how much of the day's classified activity the read/write split actually covers. Call count, not distinct users. One of the three call-classification buckets; see `read_call_count` for the per-surface data-start dates, null conditions, and date-range guidance.

  - `write_call_count: number or null`

    Number of connector tool calls on the requested day whose trusted read-only annotation marked them not read-only. Call count, not distinct users. One of the three call-classification buckets; see `read_call_count` for the per-surface data-start dates, null conditions, and date-range guidance.

  - `chat_cowork_unified_metrics: optional BetaAnalyticsConnectorChatCoworkUnifiedMetrics or null`

    Connector use recorded while members had Chat and Cowork unified (Cowork's features inside claude.ai chat) turned on, split into chat conversations and Cowork sessions. A count is null in date-range mode where it cannot be computed. Omitted from the response where Chat and Cowork unified is not available.

    - `chat: BetaAnalyticsConnectorChatCoworkUnifiedChatMetrics`

      A connector's use in chat conversations recorded while members had
      Chat and Cowork unified turned on.

      - `distinct_conversation_connector_used_count: number or null`

        Same measure as `chat_metrics.distinct_conversation_connector_used_count`, for activity recorded while members had Chat and Cowork unified turned on. Approximate (typical error <2%) in date-range mode. Null on aggregated rows where a distinct count cannot be computed.

    - `sessions: BetaAnalyticsConnectorChatCoworkUnifiedSessionsMetrics`

      A connector's use in Cowork sessions recorded while members had
      Chat and Cowork unified turned on.

      - `distinct_session_connector_used_count: number or null`

        Same measure as `cowork_metrics.distinct_session_connector_used_count`, for activity recorded while members had Chat and Cowork unified turned on. Approximate (typical error <2%) in date-range mode. Null on aggregated rows where a distinct count cannot be computed.

  - `product: optional string or null`

    Product that produced this row's activity: one of `chat`, `claude_code`, `cowork`, `office_agent`, or `chat_cowork_unified` (Chat and Cowork unified). These are the canonical Cost & Usage product names; an `office_agent` row's per-surface breakdown is in its `office_metrics`. On `/plugins` only `cowork`, `claude_code` and `chat_cowork_unified` occur (the only surfaces with plugin attribution); on `/artifacts` only `chat`, `claude_code`, `cowork` and `chat_cowork_unified` occur (the surfaces that create artifacts); `/apps/chat/projects` does not support the product dimension (a `product` entry in `group_by[]` or `filter[]` there is rejected). Present only when the request grouped by `product`.

  - `rbac_group_id: optional string or null`

    Tagged RBAC group identifier (`rbac_group_...`), matching the spend-limits API spelling. Present only when the request grouped by `rbac_group_id`.

  - `rbac_group_name: optional string or null`

    Resolved RBAC group display name, alongside `rbac_group_id` when name resolution is available. Null if the group has been deleted or its name could not be resolved; `rbac_group_id` remains the stable key.

  - `user_id: optional string or null`

    Tagged user identifier (e.g. `user_...`). Present only when the request grouped by `user_id`.

- `next_page: string or null`

  Opaque cursor for the next page, or null if there are no more results.
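
Because `rbac_group_name` can be null while `rbac_group_id` stays stable, a report can key on the ID and use the name only as a label. A minimal sketch, assuming the two values were already extracted from a row and a JSON null was mapped to an empty string; the `group_label` helper and the sample IDs are hypothetical.

```bash
# Hypothetical helper: group_label ID NAME
# Prints the display name when one resolved, otherwise the stable group ID.
# Assumption: a null rbac_group_name arrives here as an empty string.
group_label() {
  printf '%s\n' "${2:-$1}"
}

group_label rbac_group_example1 'Engineering'  # prints: Engineering
group_label rbac_group_example2 ''             # prints: rbac_group_example2
```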

#### Example

```bash
curl https://api.anthropic.com/v1/organizations/analytics/connectors \
    -H 'anthropic-version: 2026-10-21' \
    -H "Authorization: Bearer $ANTHROPIC_API_KEY"
```

##### Response (200)

```json
{
  "data": [
    {
      "chat_metrics": {
        "distinct_conversation_connector_used_count": 0
      },
      "claude_code_metrics": {
        "distinct_session_connector_used_count": 0
      },
      "connector_display_name": "connector_display_name",
      "connector_name": "connector_name",
      "cowork_metrics": {
        "distinct_session_connector_used_count": 0
      },
      "distinct_user_count": 0,
      "individual_auth_distinct_user_count": 0,
      "managed_auth_distinct_user_count": 0,
      "office_metrics": {
        "excel": {
          "distinct_session_connector_used_count": 0
        },
        "outlook": {
          "distinct_session_connector_used_count": 0
        },
        "powerpoint": {
          "distinct_session_connector_used_count": 0
        },
        "word": {
          "distinct_session_connector_used_count": 0
        }
      },
      "read_call_count": 0,
      "unclassified_call_count": 0,
      "write_call_count": 0,
      "chat_cowork_unified_metrics": {
        "chat": {
          "distinct_conversation_connector_used_count": 0
        },
        "sessions": {
          "distinct_session_connector_used_count": 0
        }
      },
      "product": "product",
      "rbac_group_id": "rbac_group_id",
      "rbac_group_name": "rbac_group_name",
      "user_id": "user_id"
    }
  ],
  "next_page": "next_page"
}
```

## Analytics › Plugins

### Get Plugin Usage

**GET** `/v1/organizations/analytics/plugins`

Get per-plugin install and invocation usage for a given day, with cursor-based pagination.

Returns plugin usage metrics for the organization across Claude Code,
Cowork, and Chat and Cowork unified (Cowork's features inside claude.ai
chat), sorted by plugin name. The `plugin_name` value `third-party` is an
aggregate bucket, not a plugin: it collects plugin activity from any
surface for which the reporting client did not provide a plugin name. As a
result, an organization's own plugins can contribute both to their own
named rows and to this bucket.

The `plugin_name` value `anthropic-skills` is usually not a plugin that
members installed. It collects use of skills that the Claude desktop app
adds to some of the Cowork and Claude Code sessions it runs, such as
Anthropic's built-in skills and skills enabled on a member's account.
Skills used in chat or in cloud sessions almost never add to this row, so
its counts can fall even when overall skill use does not, for example when
work moves to chat or cloud sessions after Chat and Cowork unified is
turned on.

Skill use recorded without any plugin does not appear in any `/plugins`
row. The `third-party` bucket does not collect it, because that row covers
only plugins whose name was not provided. Outside those desktop sessions,
such use can include skills enabled on a member's account. Use `/skills`
to track skill use.
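
To list only named plugins, a client can drop the `third-party` and `anthropic-skills` rows. A minimal sketch, assuming each row was already flattened to tab-separated `plugin_name` and `invocation_count` values; the `named_plugins` helper and the sample rows are hypothetical.

```bash
# Hypothetical helper: reads "plugin_name<TAB>invocation_count" lines on stdin
# and keeps only rows whose name is not one of the two bucket values.
named_plugins() {
  awk -F '\t' '$1 != "third-party" && $1 != "anthropic-skills"'
}

# Hypothetical sample rows; only the example-plugin row is printed.
printf 'anthropic-skills\t40\nexample-plugin\t12\nthird-party\t7\n' | named_plugins
```

A named row can undercount a plugin, since some of its activity may have landed in `third-party`.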

Use `group_by[]` to break usage out per member, per RBAC group, or per
product surface, and `filter[]` to scope results; the parameter
descriptions list the supported dimensions. Requires an API key with the
`read:analytics` scope. `starting_date` and `ending_date` select
range-rollup mode, as on `/skills`.
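
A rough sketch of a request that combines a date range, `group_by[]`, and `filter[]`. The URL and headers come from this endpoint's example; the function name and its arguments are hypothetical.

```bash
# Hypothetical helper: plugin_usage_by_product START END GROUP_ID
# Requests one rollup row per plugin and product for a single RBAC group.
# -G sends the --data-urlencode pairs as the query string of a GET request.
plugin_usage_by_product() {
  curl -sS -G https://api.anthropic.com/v1/organizations/analytics/plugins \
    -H 'anthropic-version: 2026-10-21' \
    -H "Authorization: Bearer $ANTHROPIC_API_KEY" \
    --data-urlencode "starting_date=$1" \
    --data-urlencode "ending_date=$2" \
    --data-urlencode 'group_by[]=product' \
    --data-urlencode "filter[]=rbac_group_id:$3"
}
```

For example, `plugin_usage_by_product 2026-03-01 2026-04-01 rbac_group_example` (a placeholder ID) covers all of March, since `ending_date` is exclusive. Passing the parameters with `--data-urlencode` keeps curl from treating the `[]` in their names as a URL glob pattern.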

#### Query parameters

- `date: optional string`

  UTC date in YYYY-MM-DD format. The day to get plugin usage for. Data is typically available with a 1-day lag (varies by query; the error for a too-recent date names the latest available day) and may be revised by a few percent over the following days. No earlier than 2026-01-01.

  format: date

- `ending_date: optional string`

  UTC date in YYYY-MM-DD format. End of the date range (exclusive); only valid with `starting_date`. Data is typically available with a 1-day lag (varies by query; the error for a too-recent date names the latest available day), so this can be at most today. When omitted, it defaults to today; the default is resolved once when the first page is served and reused for the rest of the pagination sequence. At most 366 days after `starting_date`.

  format: date

- `"filter[]": optional array of string`

  Filters as `dimension:value`, e.g. `filter[]=rbac_group_id:{id}`. Repeat the parameter to combine filters: values for the same dimension are combined with OR, and different dimensions are combined with AND. Supported dimensions on this endpoint: `plugin_name`, `product`, `rbac_group_id`, `user_id`. An unsupported dimension returns 400. At most 100 entries.

  Value forms: `plugin_name` matches case-insensitively. `product` is `chat_cowork_unified`, `claude_code`, or `cowork` (the only surfaces with plugin attribution); `chat_cowork_unified` is accepted only where Chat and Cowork unified is available. `rbac_group_id` takes the tagged ID (`rbac_group_...`, as emitted in responses and by the spend-limits API) or a bare group UUID, and matches users who held the group at any point during each covered UTC day (time-of-usage attribution). `user_id` takes a tagged user ID (`user_...`), as emitted in responses.

  maxItems: 100

- `"group_by[]": optional array of BetaAnalyticsPluginGroupBy`

  Dimensions to break results out by (e.g. `group_by[]=user_id`). Supported on this endpoint: `product`, `rbac_group_id`, `user_id`. On this endpoint `product` takes the values `chat_cowork_unified`, `claude_code`, or `cowork` only (the surfaces with plugin attribution). Grouped rows carry the requested dimension values as additional fields and paginate like ungrouped responses via `next_page`; an unsupported dimension returns 400. `rbac_group_id` attributes a user to every group they held at any point during each covered UTC day, so grouped rows are not an exclusive partition and can sum above org-level totals. At most 100 entries.

  maxItems: 100

  - `"product"`

  - `"rbac_group_id"`

  - `"user_id"`

- `limit: optional number`

  Number of results per page (1-1000, default 100).

  minimum: 1, maximum: 1000

- `order: optional BetaAnalyticsOrder`

  Sort direction: `asc` or `desc`. Applies to `order_by`, or to the endpoint's default sort field when `order_by` is omitted. Defaults to `asc` for the default sort field and to `desc` when `order_by` names a metric (a top-N ranking).

  - `"asc"`

  - `"desc"`

- `order_by: optional string`

  Sort field. Supported on this endpoint: `plugin_name`, `distinct_user_count`, `install_count`, `invocation_count`. An unsupported value returns 400. The default is `plugin_name`. If the request also has `group_by[]` or a filter on `product`, `rbac_group_id`, or `user_id`, sending `order_by=plugin_name`, or sending `order` without `order_by`, returns 400.

- `page: optional string`

  Opaque cursor from a previous response's `next_page` field.

- `starting_date: optional string`

  UTC date in YYYY-MM-DD format. Start of a date range (inclusive). Use either `date` or `starting_date`, not both. Data is typically available with a 1-day lag (varies by query; the error for a too-recent date names the latest available day) and may be revised by a few percent over the following days. No earlier than 2026-01-01.

  Enables rollup mode: one row per entity, aggregated over the whole range. Addable counters are summed across days. A distinct count is never summed where summing could double-count. Its range value is either recomputed exactly over the window, approximate (typical error under 2%), null, or, for creation-event counts whose per-day values cannot overlap, a per-day sum that is itself exact. Each field's own description says which applies.

  format: date
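
The date-range limits (inclusive start, exclusive end, 2026-01-01 floor, 366-day maximum) can be checked before sending a request. A minimal sketch with hypothetical helper names; the "at most today" rule is left to the server.

```bash
# Hypothetical helper: converts YYYY-MM-DD to a running day count
# (Gregorian calendar, years counted from March to simplify leap days).
day_number() {
  echo "$1" | awk -F- '{
    y = $1 + 0; m = $2 + 0; d = $3 + 0
    if (m <= 2) { y -= 1; m += 12 }
    print 365 * y + int(y / 4) - int(y / 100) + int(y / 400) + int((153 * (m - 3) + 2) / 5) + d
  }'
}

# Hypothetical helper: range_days START END
# Prints the number of UTC days covered, or fails if the range is out of bounds.
range_days() {
  start=$(day_number "$1")
  end=$(day_number "$2")
  floor=$(day_number 2026-01-01)
  span=$((end - start))  # END is exclusive, so no +1
  if [ "$start" -lt "$floor" ] || [ "$span" -gt 366 ]; then
    echo "invalid range: $1 to $2" >&2
    return 1
  fi
  echo "$span"
}

range_days 2026-03-01 2026-04-01  # prints: 31
```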

#### Headers

- `"anthropic-version": optional string`

  The version of the Claude API you want to use.

  Read more about [versioning and our version history](https://platform.claude.com/docs/en/api/versioning?sdk=http).

#### Returns

- `data: array of BetaAnalyticsPluginActivity`

  - `claude_code_metrics: BetaAnalyticsPluginClaudeCodeMetrics`

    Claude Code activity metrics for a single plugin on a given day.

    - `distinct_session_plugin_used_count: number or null`

      Number of distinct Claude Code sessions in which the plugin was invoked. Null on aggregated rows where a distinct count cannot be computed.

  - `cowork_metrics: BetaAnalyticsPluginCoworkMetrics`

    Cowork activity metrics for a single plugin on a given day.

    - `distinct_session_plugin_used_count: number or null`

      Number of distinct Cowork sessions in which the plugin was invoked. Null on aggregated rows where a distinct count cannot be computed.

  - `distinct_user_count: number`

    Number of distinct users with recorded install or invocation activity for the plugin on the requested day (install-only users count). In date-range mode, it is recomputed as an exact distinct count over the requested window, never a sum of per-day values.

  - `install_count: number or null`

    Number of distinct users who installed the plugin on the requested day. In date-range mode, it is recomputed as an exact distinct count over the requested window, never a sum of per-day values.

  - `invocation_count: number`

    Number of plugin invocations on the requested day.

  - `organization_plugin_id: string or null`

    ID of the organization's own plugin that matches this row, or null if there's no match or the ID is unknown. The Plugins API uses the same ID. Usage reported for this ID may include other plugins with the same name. A future API version will move this ID to `plugin_id`.

  - `plugin_id: string or null`

    Same as `qualified_plugin_name`. A future API version will return the plugin's ID here instead.

  - `plugin_name: string`

    Name of the plugin.

  - `qualified_plugin_name: string or null`

    Plugin and marketplace name (e.g. `serena@claude-plugins-official`). Null if it isn't known.

  - `chat_cowork_unified_metrics: optional BetaAnalyticsPluginChatCoworkUnifiedMetrics or null`

    Plugin use recorded while members had Chat and Cowork unified (Cowork's features inside claude.ai chat) turned on. A count is null in date-range mode where it cannot be computed. Omitted from the response where Chat and Cowork unified is not available.

    - `distinct_session_plugin_used_count: number or null`

      Same measure as `cowork_metrics.distinct_session_plugin_used_count`, for activity recorded while members had Chat and Cowork unified turned on. Null on aggregated rows where a distinct count cannot be computed.

  - `product: optional string or null`

    Product that produced this row's activity: one of `chat`, `claude_code`, `cowork`, `office_agent`, or `chat_cowork_unified` (Chat and Cowork unified). These are the canonical Cost & Usage product names; an `office_agent` row's per-surface breakdown is in its `office_metrics`. Present only when the request grouped by `product`.

    On `/plugins`, only `cowork`, `claude_code`, and `chat_cowork_unified` occur (the only surfaces with plugin attribution). On `/artifacts`, only `chat`, `claude_code`, `cowork`, and `chat_cowork_unified` occur (the surfaces that create artifacts). `/apps/chat/projects` does not support the product dimension (a `product` entry in `group_by[]` or `filter[]` there is rejected).

  - `rbac_group_id: optional string or null`

    Tagged RBAC group identifier (`rbac_group_...`), matching the spend-limits API spelling. Present only when the request grouped by `rbac_group_id`.

  - `rbac_group_name: optional string or null`

    Resolved RBAC group display name, alongside `rbac_group_id` when name resolution is available. Null if the group has been deleted or its name could not be resolved; `rbac_group_id` remains the stable key.

  - `user_id: optional string or null`

    Tagged user identifier (e.g. `user_...`). Present only when the request grouped by `user_id`.

- `next_page: string or null`

  Opaque cursor for the next page, or null if there are no more results.
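
`distinct_user_count` and `install_count` are recomputed over the window rather than summed, because a user active on several days would otherwise be counted more than once. A small illustration on made-up `day user` activity records (this is not how the API computes the value internally, only the counting rule it describes):

```bash
# Hypothetical activity records: one "day user" pair per line.
events='2026-03-01 user_a
2026-03-01 user_b
2026-03-02 user_a'

# Sum of per-day distinct counts = number of distinct (day, user) pairs.
summed_daily=$(printf '%s\n' "$events" | sort -u | wc -l | tr -d ' ')

# Distinct count over the whole window = number of distinct users.
window_distinct=$(printf '%s\n' "$events" | cut -d' ' -f2 | sort -u | wc -l | tr -d ' ')

echo "summed daily: $summed_daily, window: $window_distinct"
# prints: summed daily: 3, window: 2
```

To get a multi-day distinct count, request the range with `starting_date` instead of adding up daily responses.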

#### Example

```bash
curl https://api.anthropic.com/v1/organizations/analytics/plugins \
    -H 'anthropic-version: 2026-10-21' \
    -H "Authorization: Bearer $ANTHROPIC_API_KEY"
```

##### Response (200)

```json
{
  "data": [
    {
      "claude_code_metrics": {
        "distinct_session_plugin_used_count": 0
      },
      "cowork_metrics": {
        "distinct_session_plugin_used_count": 0
      },
      "distinct_user_count": 0,
      "install_count": 0,
      "invocation_count": 0,
      "organization_plugin_id": "organization_plugin_id",
      "plugin_id": "plugin_id",
      "plugin_name": "plugin_name",
      "qualified_plugin_name": "qualified_plugin_name",
      "chat_cowork_unified_metrics": {
        "distinct_session_plugin_used_count": 0
      },
      "product": "product",
      "rbac_group_id": "rbac_group_id",
      "rbac_group_name": "rbac_group_name",
      "user_id": "user_id"
    }
  ],
  "next_page": "next_page"
}
```
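
To read every page, pass each response's `next_page` back as `page` until it is null. A minimal sketch; the function name is hypothetical.

```bash
# Hypothetical helper: fetch_all_plugin_pages
# Prints each response body in turn, stopping when next_page is null.
fetch_all_plugin_pages() {
  cursor=''
  while :; do
    # The page parameter is added only once a cursor is known.
    body=$(curl -sSf -G https://api.anthropic.com/v1/organizations/analytics/plugins \
      -H 'anthropic-version: 2026-10-21' \
      -H "Authorization: Bearer $ANTHROPIC_API_KEY" \
      ${cursor:+--data-urlencode "page=$cursor"}) || return 1
    printf '%s\n' "$body"

    # A null next_page yields an empty string.
    cursor=$(printf '%s\n' "$body" | jq -r '.next_page // empty')
    [ -n "$cursor" ] || break
  done
}
```

For example, `fetch_all_plugin_pages > plugins.json` writes one JSON document per page.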

## Analytics › Skills

### Get Skill Usage

**GET** `/v1/organizations/analytics/skills`

Get per-skill usage for a given day, with cursor-based pagination.

Returns skill usage metrics for the organization, sorted by skill name.
Use `group_by[]` to break usage out per member, per RBAC group, or per
product surface, and `filter[]` to scope results; the parameter
descriptions list the supported dimensions. Available to organizations
on a Claude Enterprise plan. Requires an API key with the
`read:analytics` scope.
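
A rough sketch of scoping results with repeated `filter[]` entries, which are combined with OR within a dimension and with AND across dimensions. The URL and headers come from this endpoint's example; the function name and its arguments are hypothetical.

```bash
# Hypothetical helper: skill_usage_per_member DATE SKILL_NAME
# Matches (product = claude_code OR cowork) AND skill_name, one row per member.
skill_usage_per_member() {
  curl -sS -G https://api.anthropic.com/v1/organizations/analytics/skills \
    -H 'anthropic-version: 2026-10-21' \
    -H "Authorization: Bearer $ANTHROPIC_API_KEY" \
    --data-urlencode "date=$1" \
    --data-urlencode 'filter[]=product:claude_code' \
    --data-urlencode 'filter[]=product:cowork' \
    --data-urlencode "filter[]=skill_name:$2" \
    --data-urlencode 'group_by[]=user_id'
}
```

For example, `skill_usage_per_member 2026-03-01 example-skill` (a placeholder skill name).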

#### Query parameters

- `date: optional string`

  UTC date in YYYY-MM-DD format. The day to get skill usage for. Data is typically available with a 1-day lag (varies by query; the error for a too-recent date names the latest available day) and may be revised by a few percent over the following days. No earlier than 2026-01-01.

  format: date

- `ending_date: optional string`

  UTC date in YYYY-MM-DD format. End of the date range (exclusive); only valid with `starting_date`. Data is typically available with a 1-day lag (varies by query; the error for a too-recent date names the latest available day), so this can be at most today. When omitted, it defaults to today; the default is resolved once when the first page is served and reused for the rest of the pagination sequence. At most 366 days after `starting_date`.

  format: date

- `"filter[]": optional array of string`

  Filters as `dimension:value`, e.g. `filter[]=rbac_group_id:{id}`. Repeat the parameter to combine filters: values for the same dimension are combined with OR, and different dimensions are combined with AND. Supported dimensions on this endpoint: `product`, `rbac_group_id`, `share_status`, `skill_name`, `user_id`. An unsupported dimension returns 400. At most 100 entries.

  Value forms: `product` is one of `chat_cowork_unified`, `chat`, `claude_code`, `cowork`, or `office_agent`; `chat_cowork_unified` is accepted only where Chat and Cowork unified is available. `rbac_group_id` takes the tagged ID (`rbac_group_...`, as emitted in responses and by the spend-limits API) or a bare group UUID, and matches users who held the group at any point during each covered UTC day (time-of-usage attribution). `share_status` is one of `organization`, `private`, or `public`. `skill_name` matches case-insensitively. `user_id` takes a tagged user ID (`user_...`), as emitted in responses.

  maxItems: 100

- `"group_by[]": optional array of BetaAnalyticsSkillGroupBy`

  Dimensions to break results out by (e.g. `group_by[]=user_id`). Supported on this endpoint: `product`, `rbac_group_id`, `user_id`. Grouped rows carry the requested dimension values as additional fields and paginate like ungrouped responses via `next_page`; an unsupported dimension returns 400. `rbac_group_id` attributes a user to every group they held at any point during each covered UTC day, so grouped rows are not an exclusive partition and can sum above org-level totals. At most 100 entries.

  maxItems: 100

  - `"product"`

  - `"rbac_group_id"`

  - `"user_id"`

- `limit: optional number`

  Number of results per page (1-1000, default 100).

  minimum: 1, maximum: 1000

- `order: optional BetaAnalyticsOrder`

  Sort direction: `asc` or `desc`. Applies to `order_by`, or to the endpoint's default sort field when `order_by` is omitted. Defaults to `asc` for the default sort field and to `desc` when `order_by` names a metric (a top-N ranking).

  - `"asc"`

  - `"desc"`

- `order_by: optional string`

  Sort field. Supported on this endpoint: `skill_name`, `attributed_list_price`, `distinct_user_count`, `estimated_overage_spend`, `invocation_count`. An unsupported value returns 400. The default is `skill_name`. If the request also has `group_by[]` or a filter on `product`, `rbac_group_id`, or `user_id`, sending `order_by=skill_name`, or sending `order` without `order_by`, returns 400.

- `page: optional string`

  Opaque cursor from a previous response's `next_page` field.

- `starting_date: optional string`

  UTC date in YYYY-MM-DD format. Start of a date range (inclusive). Use either `date` or `starting_date`, not both. Data is typically available with a 1-day lag (varies by query; the error for a too-recent date names the latest available day) and may be revised by a few percent over the following days. No earlier than 2026-01-01.

  Enables rollup mode: one row per entity, aggregated over the whole range. Addable counters are summed across days. A distinct count is never summed where summing could double-count. Its range value is either recomputed exactly over the window, approximate (typical error under 2%), null, or, for creation-event counts whose per-day values cannot overlap, a per-day sum that is itself exact. Each field's own description says which applies.

  format: date
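
Combining `order_by` with `limit` yields a top-N ranking. A minimal sketch using only the parameters listed above; the function name, its arguments, and the default of 10 rows are hypothetical.

```bash
# Hypothetical helper: top_skills START [N]
# Ranks skills by invocation_count from START onward.
# order is omitted because it defaults to desc for a metric;
# ending_date is omitted because it defaults to today (exclusive).
top_skills() {
  curl -sS -G https://api.anthropic.com/v1/organizations/analytics/skills \
    -H 'anthropic-version: 2026-10-21' \
    -H "Authorization: Bearer $ANTHROPIC_API_KEY" \
    --data-urlencode "starting_date=$1" \
    --data-urlencode 'order_by=invocation_count' \
    --data-urlencode "limit=${2:-10}"  # assumption: 10 rows if N is not given
}
```

For example, `top_skills 2026-03-01 5` requests the five most-invoked skills on the first page.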

#### Headers

- `"anthropic-version": optional string`

  The version of the Claude API you want to use.

  Read more about [versioning and our version history](https://platform.claude.com/docs/en/api/versioning?sdk=http).

#### Returns

- `data: array of BetaAnalyticsSkillActivity`

  - `attributed_list_price: string or null`

    List-price (rate-card) value of the member requests attributed to this skill, as a decimal string in the minor unit of `currency` (cents for USD), from Claude Code, Cowork, and Office Agent request-level attribution. This is the value of requests that involved the skill, not the skill's incremental cost. Unlike `estimated_overage_spend`, it reflects usage value regardless of how that usage was funded (seat-covered usage counts), but it is undiscounted and does not tie to billed spend or the organization's spend reporting.

    claude.ai chat usage carries no request-level attribution and contributes nothing, so the field is null on `chat` product rows, and on ungrouped rows it covers the Claude Code, Cowork, and Office Agent share only (null when no attributable usage exists). It is also null under the same conditions as `estimated_overage_spend`: when spend reporting is not enabled for this organization, and on `office_agent` product cuts dated before 2026-06-18 (the Office Agent attribution data-start). `"0"` means attributable usage existed but none was attributed to this skill.

    Addable across days: date-range rollup mode returns the window's sum. On `group_by[]` and `filter[]` shapes, both amounts can total below the ungrouped value for the same skill over the same date or range, because spend attributed to a member–skill pair with no counted usage on that day is excluded from those cuts.

  - `chat_metrics: BetaAnalyticsSkillChatMetrics`

    Claude.ai activity metrics for a single skill on a given day.

    - `distinct_conversation_skill_used_count: number or null`

      Number of distinct conversations in which the skill was used. A skill counts as used only when it is explicitly activated: the model (or the user, via the skill's slash command) invokes it, reading its instructions into context as part of that activation. Skills that are merely installed or listed as available, or whose content reaches the context without an activation (preloaded, hook-injected, or read as a plain file), are not counted. Approximate (typical error <2%) in date-range mode. Null on aggregated rows where a distinct count cannot be computed.

  - `claude_code_metrics: BetaAnalyticsSkillClaudeCodeMetrics`

    Claude Code activity metrics for a single skill on a given day.

    - `distinct_session_skill_used_count: number or null`

      Number of distinct Claude Code sessions in which the skill was used. A skill counts as used only when it is explicitly activated: the model (or the user, via the skill's slash command) invokes it, reading its instructions into context as part of that activation. Skills that are merely installed or listed as available, or whose content reaches the context without an activation (preloaded, hook-injected, or read as a plain file), are not counted. Approximate (typical error <2%) in date-range mode. Null on aggregated rows where a distinct count cannot be computed.

  - `cowork_metrics: BetaAnalyticsSkillCoworkMetrics`

    Cowork activity metrics for a single skill on a given day.

    - `distinct_session_skill_used_count: number or null`

      Number of distinct Cowork sessions in which the skill was used. A skill counts as used only when it is explicitly activated: the model (or the user, via the skill's slash command) invokes it, reading its instructions into context as part of that activation. Skills that are merely installed or listed as available, or whose content reaches the context without an activation (preloaded, hook-injected, or read as a plain file), are not counted. Approximate (typical error <2%) in date-range mode. Null on aggregated rows where a distinct count cannot be computed.

  - `currency: string or null`

    Currency for this row's monetary fields (`estimated_overage_spend` and `attributed_list_price`), as an uppercase ISO 4217 code. Always `"USD"` when either amount is populated; null whenever both amounts are null.

  - `distinct_user_count: number`

    Number of distinct users who used the skill on the requested day. In date-range mode, it is recomputed as an exact distinct count over the requested window, never a sum of per-day values. A skill counts as used only when it is explicitly activated: the model (or the user, via the skill's slash command) invokes it, reading its instructions into context as part of that activation. Skills that are merely installed or listed as available, or whose content reaches the context without an activation (preloaded, hook-injected, or read as a plain file), are not counted.

  - `enable_count: number or null`

    Number of distinct accounts that enabled this skill on the requested day (claude.ai only; the skill analog of plugin `install_count`). The count is org-wide. It is null when enable reporting is not enabled for this organization, or when the request scopes to `user_id`, `rbac_group_id`, or `product` via `group_by[]` or `filter[]` (an org-wide count would be misleading on per-cut rows). This is a distinct count, not an event count: summing across days double-counts members who enable the skill on more than one day, so it is also null in date-range rollup mode (`starting_date`/`ending_date`).

  - `estimated_overage_spend: string or null`

    Estimated overage spend attributed to this skill, as a decimal string in the minor unit of `currency` (cents for USD; `"1250"` is $12.50, and fractional cents are possible). It allocates each member's daily post-discount, pre-credit metered overage spend across the skills the member used. The cost basis is the same as the organization's spend reporting and the Cost & Usage API, so per-skill figures are directly comparable. Spend with no skill attribution, including any member-day without skill invocations, is not represented, so skill rows sum to at most those totals.

    Overage only: usage covered by included seat allowances bills nothing and allocates $0 here; see `attributed_list_price` for the funding-independent usage value. Claude Code, Cowork, and Office Agent spend use request-level skill attribution; claude.ai chat spend is approximated in proportion to skill-invoking messages. This is an estimate, not a billing number, and it is the cost of the requests or messages that involved the skill, not the skill's incremental cost (the same request would still have cost something without the skill active).

    `"0"` means no overage spend was attributed. Null when spend reporting is not enabled for this organization, and on `office_agent` product cuts dated before 2026-06-18 (the Office Agent attribution data-start). Addable across days: date-range rollup mode (`starting_date`/`ending_date`) returns the window's sum. With `group_by[]=user_id`, each row carries the user's own attributed spend. On `group_by[]` and `filter[]` shapes, both amounts can total below the ungrouped value for the same skill over the same date or range, because spend attributed to a member–skill pair with no counted usage on that day is excluded from those cuts.

  - `invocation_count: number or null`

    Total number of times this skill was invoked on the requested day (the skill analog of plugin `invocation_count`). Unlike `distinct_user_count`, which counts users, this counts uses. A skill counts as used only when it is explicitly activated: the model (or the user, via the skill's slash command) invokes it, reading its instructions into context as part of that activation. Skills that are merely installed or listed as available, or whose content reaches the context without an activation (preloaded, hook-injected, or read as a plain file), are not counted. Null when invocation reporting is not enabled for this organization. Sum across a date range for total uses in the window; date-range rollup mode (`starting_date`/`ending_date`) returns this sum directly.

  - `office_metrics: BetaAnalyticsSkillOfficeMetrics`

    Office Agent activity metrics for a single skill on a given day, broken out by Office product.

    - `excel: BetaAnalyticsSkillOfficeProductMetrics`

      Office Agent activity metrics for a single skill on a given day within one Office product.

      - `distinct_session_skill_used_count: number or null`

        Number of distinct Office Agent sessions in which the skill was used. A skill counts as used only when it is explicitly activated: the model (or the user, via the skill's slash command) invokes it, reading its instructions into context as part of that activation. Skills that are merely installed or listed as available, or whose content reaches the context without an activation (preloaded, hook-injected, or read as a plain file), are not counted. Approximate (typical error <2%) in date-range mode. Null on aggregated rows where a distinct count cannot be computed.

    - `outlook: BetaAnalyticsSkillOfficeProductMetrics`

      Office Agent activity metrics for a single skill on a given day within one Office product.

    - `powerpoint: BetaAnalyticsSkillOfficeProductMetrics`

      Office Agent activity metrics for a single skill on a given day within one Office product.

    - `word: BetaAnalyticsSkillOfficeProductMetrics`

      Office Agent activity metrics for a single skill on a given day within one Office product.

  - `plugin_id: string or null`

    ID of the plugin that the skill came from, as the Plugins API returns it. Null if that isn't known, and for Anthropic's plugins.

  - `share_status: "organization" or "private" or "public" or null`

    Skill share status (claude.ai only): one of `private`, `organization`, or `public`. Null for skills used only in Claude Code or Office (no per-skill share-status concept) and when share-status reporting is not yet available for the organization. Filterable via `filter[]=share_status:{value}`.

    - `"organization"`

    - `"private"`

    - `"public"`

  - `skill_display_name: string or null`

    Human-readable display name for rows whose `skill_name` is an opaque skill ID (user and organization skill types and plugin-delivered skills, whose user-defined names are generally withheld from usage reports). Names resolve for organization-shared skills and for skills delivered by the organization's own plugins (its plugin marketplaces and its library); plugin skill names are shown without their `plugin:` prefix. The literal `unknown` bucket row gets a fixed `Unknown skill` label.

    For a member's own skill (private or personal-plugin), the value is null unless the skill's owner used it from Claude Code or Cowork in the requested period, in which case it shows the name that client reported at the time. Apart from that, the names of members' own skills are not disclosed to analytics-key holders. Also null for Anthropic-provided plugin skills (not resolved), for an organization skill or plugin whose name can no longer be found (for example, one since deleted), when `skill_name` is already a display name, or when display-name resolution is not enabled for this organization.

  - `skill_name: string`

    Name of the skill.

  - `chat_cowork_unified_metrics: optional BetaAnalyticsSkillChatCoworkUnifiedMetrics or null`

    Skill use recorded while members had Chat and Cowork unified (Cowork's features inside claude.ai chat) turned on, split into chat conversations and Cowork sessions. A count is null in date-range mode where it cannot be computed. Omitted from the response where Chat and Cowork unified is not available.

    - `chat: BetaAnalyticsSkillChatCoworkUnifiedChatMetrics`

      A skill's use in chat conversations recorded while members had
      Chat and Cowork unified turned on.

      - `distinct_conversation_skill_used_count: number or null`

        Same measure as `chat_metrics.distinct_conversation_skill_used_count`, for activity recorded while members had Chat and Cowork unified turned on. Approximate (typical error <2%) in date-range mode. Null on aggregated rows where a distinct count cannot be computed.

    - `sessions: BetaAnalyticsSkillChatCoworkUnifiedSessionsMetrics`

      A skill's use in Cowork sessions recorded while members had Chat
      and Cowork unified turned on.

      - `distinct_session_skill_used_count: number or null`

        Same measure as `cowork_metrics.distinct_session_skill_used_count`, for activity recorded while members had Chat and Cowork unified turned on. Approximate (typical error <2%) in date-range mode. Null on aggregated rows where a distinct count cannot be computed.

  - `product: optional string or null`

    Product that produced this row's activity: one of `chat`, `claude_code`, `cowork`, `office_agent`, or `chat_cowork_unified` (Chat and Cowork unified). These are the canonical Cost & Usage product names; an `office_agent` row's per-surface breakdown is in its `office_metrics`. Present only when the request grouped by `product`.

    On `/plugins`, only `cowork`, `claude_code`, and `chat_cowork_unified` occur (the only surfaces with plugin attribution). On `/artifacts`, only `chat`, `claude_code`, `cowork`, and `chat_cowork_unified` occur (the surfaces that create artifacts). `/apps/chat/projects` does not support the product dimension (a `product` entry in `group_by[]` or `filter[]` there is rejected).

  - `rbac_group_id: optional string or null`

    Tagged RBAC group identifier (`rbac_group_...`), matching the spend-limits API spelling. Present only when the request grouped by `rbac_group_id`.

  - `rbac_group_name: optional string or null`

    Resolved RBAC group display name, alongside `rbac_group_id` when name resolution is available. Null if the group has been deleted or its name could not be resolved; `rbac_group_id` remains the stable key.

  - `user_id: optional string or null`

    Tagged user identifier (e.g. `user_...`). Present only when the request grouped by `user_id`.

- `next_page: string or null`

  Opaque cursor for the next page, or null if there are no more results.

#### Example

```bash
curl https://api.anthropic.com/v1/organizations/analytics/skills \
    -H 'anthropic-version: 2026-10-21' \
    -H "Authorization: Bearer $ANTHROPIC_API_KEY"
```
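
The `product`, `rbac_group_id`, and `user_id` fields appear only on grouped requests. The following is a minimal sketch of such a request, assuming this endpoint takes repeated `group_by[]` entries in the same form as the other analytics endpoints. The function name `skills_by_product_and_group` is hypothetical.

```bash
# Hypothetical helper. Assumption: /skills accepts repeated group_by[] entries.
skills_by_product_and_group() {
  # -G sends the --data-urlencode pairs as a query string instead of a body.
  curl -G https://api.anthropic.com/v1/organizations/analytics/skills \
      -H 'anthropic-version: 2026-10-21' \
      -H "Authorization: Bearer $ANTHROPIC_API_KEY" \
      --data-urlencode 'group_by[]=product' \
      --data-urlencode 'group_by[]=rbac_group_id'
}
```

When storing the rows, key them on `rbac_group_id`, because `rbac_group_name` can be null.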

##### Response (200)

```json
{
  "data": [
    {
      "attributed_list_price": "attributed_list_price",
      "chat_metrics": {
        "distinct_conversation_skill_used_count": 0
      },
      "claude_code_metrics": {
        "distinct_session_skill_used_count": 0
      },
      "cowork_metrics": {
        "distinct_session_skill_used_count": 0
      },
      "currency": "currency",
      "distinct_user_count": 0,
      "enable_count": 0,
      "estimated_overage_spend": "estimated_overage_spend",
      "invocation_count": 0,
      "office_metrics": {
        "excel": {
          "distinct_session_skill_used_count": 0
        },
        "outlook": {
          "distinct_session_skill_used_count": 0
        },
        "powerpoint": {
          "distinct_session_skill_used_count": 0
        },
        "word": {
          "distinct_session_skill_used_count": 0
        }
      },
      "plugin_id": "plugin_id",
      "share_status": "organization",
      "skill_display_name": "skill_display_name",
      "skill_name": "skill_name",
      "chat_cowork_unified_metrics": {
        "chat": {
          "distinct_conversation_skill_used_count": 0
        },
        "sessions": {
          "distinct_session_skill_used_count": 0
        }
      },
      "product": "product",
      "rbac_group_id": "rbac_group_id",
      "rbac_group_name": "rbac_group_name",
      "user_id": "user_id"
    }
  ],
  "next_page": "next_page"
}
```

## Analytics › Artifacts

### Get Artifact Activity

**GET** `/v1/organizations/analytics/artifacts`

Get artifact-creation activity for a given day, broken out by MIME type.

Returns the full (`artifact_type`, `is_shared`) cube for the organization,
that is, counts broken out by both dimensions together. The cube can be
broken out further per product, per member, or per RBAC group via
`group_by[]`, and scoped via `filter[]`. Only grouped queries paginate;
`next_page` is null otherwise. Requires an API key with the
`read:analytics` scope.

#### Query parameters

- `date: string`

  The UTC day to get artifact activity for, in YYYY-MM-DD format. Must be no earlier than 2026-01-01. Data is typically available with a 1-day lag (varies by query; the error for a too-recent date names the latest available day) and may be revised by a few percent over the following days.

  format: date

- `"filter[]": optional array of string`

  Filters as `dimension:value`, e.g. `filter[]=rbac_group_id:{id}`. Repeat the parameter to add conditions: entries for the same dimension combine with OR, and entries for different dimensions combine with AND. Supported dimensions on this endpoint: `artifact_type`, `is_shared`, `product`, `rbac_group_id`, `user_id`. An unsupported dimension returns 400. At most 100 entries.

  Value forms: `artifact_type` is a canonical artifact MIME type (e.g. `text/markdown`) or `other`. `is_shared` is `true` or `false`. `product` is `chat_cowork_unified`, `chat`, `claude_code`, or `cowork` (the surfaces that create artifacts); `chat_cowork_unified` is accepted only where Chat and Cowork unified is available. `rbac_group_id` takes the tagged ID (`rbac_group_...`, as emitted in responses and by the spend-limits API) or a bare group UUID, and matches users who held the group at any point during each covered UTC day (time-of-usage attribution). `user_id` takes a tagged user ID (`user_...`), as emitted in responses.

  maxItems: 100

- `"group_by[]": optional array of BetaAnalyticsArtifactGroupBy`

  Dimensions to break results out by: any combination of `product`, `user_id`, and `rbac_group_id`. The ungrouped artifact-type cube is finite and returned in full; grouped queries multiply the cube and paginate via `next_page`. `product` is one of `chat_cowork_unified`, `chat`, `claude_code`, or `cowork` (the surfaces that create artifacts). `rbac_group_id` attributes a user to every group they held at any point during the requested UTC day, so grouped rows are not an exclusive partition. At most 100 entries.

  maxItems: 100

  - `"product"`

  - `"rbac_group_id"`

  - `"user_id"`

- `limit: optional number`

  Maximum rows to return (1-1000, default 100). The ungrouped artifact-type cube is finite and returned in full; `limit` is the page size only when `group_by[]` multiplies the cube.

  minimum: 1, maximum: 1000

- `page: optional string`

  Opaque cursor from a previous response's `next_page` field. Only valid with `group_by[]`; the ungrouped cube is never paginated.
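
As a minimal sketch of how `filter[]` entries combine, the request below selects shared artifacts that are either Markdown or SVG, broken out by product. The function name `shared_markdown_or_svg` is hypothetical; the parameters and values come from this page.

```bash
# Hypothetical helper. $1 is the UTC day in YYYY-MM-DD format.
shared_markdown_or_svg() {
  # The two artifact_type entries combine with OR;
  # the is_shared entry combines with them using AND.
  curl -G https://api.anthropic.com/v1/organizations/analytics/artifacts \
      -H 'anthropic-version: 2026-10-21' \
      -H "Authorization: Bearer $ANTHROPIC_API_KEY" \
      --data-urlencode "date=$1" \
      --data-urlencode 'filter[]=artifact_type:text/markdown' \
      --data-urlencode 'filter[]=artifact_type:image/svg+xml' \
      --data-urlencode 'filter[]=is_shared:true' \
      --data-urlencode 'group_by[]=product'
}
```

Call it as `shared_markdown_or_svg 2026-09-01`. `--data-urlencode` is used instead of `-d` because an unencoded `+`, as in `image/svg+xml`, is commonly decoded as a space in a query string.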

#### Headers

- `"anthropic-version": optional string`

  The version of the Claude API you want to use.

  See [API versioning and version history](https://platform.claude.com/docs/en/api/versioning?sdk=http) for details.

#### Returns

- `data: array of BetaAnalyticsArtifactActivity`

  - `artifact_type: string`

    Canonical artifact MIME type (e.g. `text/markdown`, `application/vnd.ant.react`, `image/svg+xml`), or `other`. Claude Code and Cowork artifacts report as `text/html`.

  - `artifacts_created_count: number`

    Number of artifacts created in this bucket on the requested day.

  - `distinct_user_count: number`

    Number of distinct users who created artifacts in this bucket on the requested day.

  - `is_shared: boolean`

    Whether the artifacts in this bucket have ever been shared (a Claude Code / Cowork artifact is shared once anyone beyond its creator may open it: named members, the whole organization, or anyone with the link).

  - `published_artifacts_created_count: number`

    Number of the artifacts counted in `artifacts_created_count` that have been published (for Claude Code / Cowork artifacts: open to anyone with the link). Never exceeds `artifacts_created_count`.

  - `product: optional string or null`

    Product that produced this row's activity: one of `chat`, `claude_code`, `cowork`, `office_agent`, or `chat_cowork_unified` (Chat and Cowork unified). These are the canonical Cost & Usage product names; an `office_agent` row's per-surface breakdown is in its `office_metrics`. Present only when the request grouped by `product`.

    The values that occur depend on the endpoint. On `/plugins`, only `cowork`, `claude_code`, and `chat_cowork_unified` occur (the only surfaces with plugin attribution). On `/artifacts`, only `chat`, `claude_code`, `cowork`, and `chat_cowork_unified` occur (the surfaces that create artifacts). `/apps/chat/projects` does not support the product dimension and rejects a `product` entry in `group_by[]` or `filter[]`.

  - `rbac_group_id: optional string or null`

    Tagged RBAC group identifier (`rbac_group_...`), matching the spend-limits API spelling. Present only when the request grouped by `rbac_group_id`.

  - `rbac_group_name: optional string or null`

    Resolved RBAC group display name, alongside `rbac_group_id` when name resolution is available. Null if the group has been deleted or its name could not be resolved; `rbac_group_id` remains the stable key.

  - `user_id: optional string or null`

    Tagged user identifier (e.g. `user_...`). Present only when the request grouped by `user_id`.

- `next_page: string or null`

  Cursor for the next page of a grouped query; always null for the ungrouped artifact-type cube, which is returned in full.
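
A grouped query can be read to the end by passing each `next_page` value back as `page` until it is null. This is a minimal sketch: the function name `artifacts_by_user` is hypothetical, and the `sed` extraction assumes the cursor contains no double quotes. A JSON parser is the safer choice in production.

```bash
# Hypothetical helper. Prints every page of per-user results for day $1.
artifacts_by_user() {
  day="$1"
  cursor=""
  while :; do
    # Rebuild the query arguments for this page.
    set -- --data-urlencode "date=$day" \
        --data-urlencode 'group_by[]=user_id' \
        --data-urlencode 'limit=1000'
    if [ -n "$cursor" ]; then
      set -- "$@" --data-urlencode "page=$cursor"
    fi

    # -f makes curl exit non-zero on an HTTP error such as a 400.
    body=$(curl -sSf -G https://api.anthropic.com/v1/organizations/analytics/artifacts \
        -H 'anthropic-version: 2026-10-21' \
        -H "Authorization: Bearer $ANTHROPIC_API_KEY" \
        "$@") || return 1
    printf '%s\n' "$body"

    # Assumption: the cursor has no embedded quotes. A null next_page
    # does not match the pattern, so cursor is empty and the loop ends.
    cursor=$(printf '%s\n' "$body" | sed -n 's/.*"next_page": *"\([^"]*\)".*/\1/p')
    [ -n "$cursor" ] || break
  done
}
```

The cursor is opaque, so the loop passes it back unchanged and keeps the other parameters identical on every page.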

#### Example

```bash
curl -G https://api.anthropic.com/v1/organizations/analytics/artifacts \
    -H 'anthropic-version: 2026-10-21' \
    -H "Authorization: Bearer $ANTHROPIC_API_KEY" \
    -d 'date=2026-09-01'
```

##### Response (200)

```json
{
  "data": [
    {
      "artifact_type": "artifact_type",
      "artifacts_created_count": 0,
      "distinct_user_count": 0,
      "is_shared": true,
      "published_artifacts_created_count": 0,
      "product": "product",
      "rbac_group_id": "rbac_group_id",
      "rbac_group_name": "rbac_group_name",
      "user_id": "user_id"
    }
  ],
  "next_page": "next_page"
}
```
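
Because `rbac_group_id` rows are not an exclusive partition, adding them up can overstate the organization total. The sketch below illustrates this with made-up input, assuming a user's artifacts count once in each group they held that day. The function name `compare_totals`, the input format, and all values are hypothetical.

```bash
# Hypothetical input, one line per user: <user> <artifacts> <comma-separated groups>
compare_totals() {
  awk '{
    ungrouped += $2              # each artifact counted once
    n = split($3, groups, ",")   # number of groups the user held
    grouped += $2 * n            # assumption: counted once per group
  }
  END { printf "ungrouped=%d grouped_sum=%d\n", ungrouped, grouped }'
}

printf '%s\n' 'user_a 3 eng,design' 'user_b 2 eng' | compare_totals
# ungrouped=5 grouped_sum=8
```

For an organization-wide total, read the ungrouped cube instead of summing per-group rows.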

## Analytics › Usage

### Get Token Usage By Dimension

**GET** `/v1/organizations/analytics/usage`

Get token usage across a date range, broken out by dimension.

Returns one row per combination of the requested `group_by[]`
dimensions (and time bucket, when `time_bucket_width` is set) that has
usage in the range, ranked by the `order_by` metric or ordered by time
bucket; every combination is returned across pages. With no `group_by[]`
and no `time_bucket_width`, a single row aggregates the whole range.
Includes all usage, whether or not it is attributable to a seat user.
Requires an API key with the `read:analytics` scope, or an Admin API key.

This endpoint is in beta and is not available to organizations with HIPAA
readiness enabled: their API requests return a 400 error. A parent
organization's report across its child organizations leaves out the child
organizations that have HIPAA readiness enabled. If the parent has child
organizations and all of them have HIPAA readiness enabled, the request
returns a 400 error.
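
The two row shapes can be sketched as follows. The function names and the date range are hypothetical, and the `Authorization` and `anthropic-version` headers are assumed to match the other examples on this page.

```bash
# Hypothetical wrapper: one example week, extra query arguments passed through.
# Assumption: same auth and version headers as the other analytics examples.
get_usage() {
  curl -G https://api.anthropic.com/v1/organizations/analytics/usage \
      -H 'anthropic-version: 2026-10-21' \
      -H 'anthropic-beta: analytics-usage-cost-2026-08-24' \
      -H "Authorization: Bearer $ANTHROPIC_API_KEY" \
      --data-urlencode 'starting_at=2026-09-01T00:00:00Z' \
      --data-urlencode 'ending_at=2026-09-08T00:00:00Z' \
      "$@"
}

# No group_by[] and no time_bucket_width: one row for the whole range.
usage_total() {
  get_usage
}

# One row per (day, model) pair with usage, oldest day first.
usage_daily_by_model() {
  get_usage \
      --data-urlencode 'group_by[]=model' \
      --data-urlencode 'time_bucket_width=1d' \
      --data-urlencode 'order_by=time' \
      --data-urlencode 'order=asc'
}
```

`ending_at` is exclusive, so the example range covers September 1 through September 7.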

#### Query parameters

- `starting_at: string`

  Start of range, inclusive. RFC 3339 tz-aware. Must be no earlier than 2026-01-01T00:00:00Z and, on the first page, on a UTC day no more than 456 days before the current UTC day.

  format: date-time

- `"actor_ids[]": optional array of string`

  Filter to usage attributed to specific identities, by tagged ID: a `user_...`, `svac_...` (service account), or `apikey_...` ID. An `apikey_` entry matches only usage attributed to the key itself, not usage on that key attributed to a user or service account (use `api_key_ids[]` for every request a key authenticated). Federated identities have no tagged ID; select them with `actor_types[]`. Use `group_by[]=actor` to break out per-identity values.

  maxItems: 100

- `"actor_types[]": optional array of BetaAnalyticsActorType`

  Filter to usage attributed to specific kinds of identity. Use `group_by[]=actor_type` to break out per-kind values.

  maxItems: 100

  - `"api_actor"`

  - `"federated_actor"`

  - `"service_account_actor"`

  - `"user_actor"`

- `"agent_ids[]": optional array of string`

  Filter to usage incurred by sessions of specific Claude Managed Agents agents. Use `group_by[]=agent_id` to break out per-agent values.

  maxItems: 100

- `"api_key_ids[]": optional array of string`

  Filter to usage authenticated by specific API keys, by tagged API key ID (`apikey_...`), whichever identity the usage is attributed to. Include an empty entry (`api_key_ids[]=`) to also match usage that no API key authenticated. Use `group_by[]=api_key_id` to break out per-key values; usage without a key has a null `api_key_id`.

  maxItems: 100

- `"claude_project_ids[]": optional array of string`

  Filter to usage in specific claude.ai Projects, by Project ID (for example `claude_proj_...` or `chan_...`), matched exactly. Usage outside a Project never matches. Use `group_by[]=claude_project_id` to break out per-Project values.

  maxItems: 100

- `"claude_tag_categories[]": optional array of BetaAnalyticsClaudeTagCategory`

  Filter to Claude Tag (Claude in Slack) usage in specific spend categories. Usage with no category never matches. Use `group_by[]=claude_tag_category` to break out per-category values.

  maxItems: 100

  - `"dm"`

  - `"engaged"`

  - `"monitoring"`

  - `"proactive"`

  - `"scheduled"`

- `"claude_tag_user_ids[]": optional array of string`

  Filter to Claude Tag (Claude in Slack) usage attributed to specific Slack users, by Slack user ID (for example `U0123ABCDEF`), not claude.ai user ID. Usage that is not Claude Tag, and Claude Tag usage not attributed to a single user, never matches. Use `group_by[]=claude_tag_user_id` to break out per-user values.

  maxItems: 100

- `"context_windows[]": optional array of BetaAnalyticsContextWindow`

  Filter to specific context-window pricing tiers. Use `group_by[]=context_window` to break out per-tier values.

  maxItems: 100

  - `"0-200k"`

  - `"200k-1M"`

- `"deployment_ids[]": optional array of string`

  Filter to usage incurred by Claude Managed Agents sessions that specific deployments started. Use `group_by[]=deployment_id` to break out per-deployment values.

  maxItems: 100

- `ending_at: optional string`

  End of range, exclusive. Required when `time_bucket_width` is set. Without `time_bucket_width`, defaults to the earlier of now and `starting_at` + 31 days. The range may span at most 31 days. With `claude_project_id` or a tag in `group_by[]`, the limit can be lower and `ending_at` can be required: see the `claude_project_id` row field and `group_by[]`. A `starting_at` or `ending_at` in the last second of a minute, such as 23:59:59, counts as the start of the next minute.

  format: date-time

- `"environment_ids[]": optional array of string`

  Filter to usage incurred by Claude Managed Agents sessions that ran in specific environments. Use `group_by[]=environment_id` to break out per-environment values.

  maxItems: 100

- `exclude_deleted_users: optional boolean`

  If true, omit rows whose `actor` is a `user_actor` with `deleted: true`. Requires `group_by[]=actor`. Rows for other actor types, and rows whose `actor` is null, are always kept. A page may contain fewer than `limit` rows; use `has_more` and `next_page` to paginate as usual.

  default: false

- `"group_by[]": optional array of BetaAnalyticsUsageGroupBy or string`

  Dimensions to break usage out by (at most 5). Returns one row per combination of their values with usage in the range (and per time bucket, when `time_bucket_width` is set); every combination is returned across pages rather than a capped top set. When omitted, a single row aggregates the whole range.

  Also takes up to 5 claude.ai Project tags, as `tags.claude_project[<key>]`, such as `tags.claude_project[cost_code]`; these don't count toward the 5 dimensions. `tags.claude_apps[<key>]` tags work the same way, and the two kinds share the limit of 5 tags. A `tags.claude_apps[<key>]` tag shows the chat or session's value for usage with no `claude_project_id`, and otherwise the Project's value; if the Project has no value for the key, the tag is null. A value set on a chat or session while it's in that Project may or may not count. With `time_bucket_width` "1h" or "1m", `group_by[]` takes only 1 tag.

  Grouping by a tag has the date-range limits given on the `claude_project_id` row field, and cannot be combined with `group_by[]=rbac_group_id` or the `rbac_group_ids[]` filter. For those date-range limits, one `tags.claude_apps[<key>]` key counts as grouping by Project. Combined with `claude_project_id`, it needs daily buckets or none. Combined with a Project tag or another `tags.claude_apps[<key>]` key, it counts as another dimension for those limits, though not toward the 5 dimensions. For a parent organization's API key, or where the organization can't use these tags, a request that groups by one returns a 400 error.

  maxItems: 100

  - `BetaAnalyticsUsageGroupBy = "actor" or "actor_type" or "agent_id" or 18 more`

    - `"actor"`

    - `"actor_type"`

    - `"agent_id"`

    - `"api_key_id"`

    - `"claude_project_id"`

    - `"claude_tag_category"`

    - `"claude_tag_user_id"`

    - `"context_window"`

    - `"deployment_id"`

    - `"environment_id"`

    - `"inference_geo"`

    - `"model"`

    - `"organization_id"`

    - `"product"`

    - `"rbac_group_id"`

    - `"service_tier"`

    - `"session_id"`

    - `"slack_channel_id"`

    - `"speed"`

    - `"user_profile_id"`

    - `"workspace_id"`

  - `string`

- `"inference_geos[]": optional array of BetaAnalyticsInferenceGeoFilter`

  Filter to specific inference regions. `not_available` matches rows where the region is unset. Use `group_by[]=inference_geo` to break out per-region values.

  maxItems: 100

  - `"global"`

  - `"not_available"`

  - `"us"`

- `limit: optional number`

  Number of rows per page (1-1000, default 20). On the cost endpoint only, `cost_type`/`token_type` fan-out rows do not count toward this limit, so `data` can exceed it there.

  default: 20, minimum: 1, maximum: 1000

- `"models[]": optional array of string`

  Models to include. Defaults to all models. Use `group_by[]=model` to break out per-model values.

  maxItems: 100

- `order: optional BetaAnalyticsUsageCostSortOrder`

  Sort direction of the `order_by` metric, or of the time buckets when `order_by` is `time` and `time_bucket_width` is set. Defaults to `desc`.

  - `"asc"`

  - `"desc"`

- `order_by: optional BetaAnalyticsUsageOrderBy`

  Row order. A metric ranks rows by that metric in the `order` direction. `time` orders rows by time bucket in the `order` direction (newest first by default) and, within a bucket, by `total_tokens`, highest first. `time` takes effect only with `time_bucket_width`; without it, `time` is the same as `total_tokens`. Defaults to `total_tokens`.

  - `"output_tokens"`

  - `"requests"`

  - `"time"`

  - `"total_tokens"`

  - `"uncached_input_tokens"`

- `"organization_ids[]": optional array of string`

  Filter a parent organization's report to specific child organizations, by organization UUID or `org_` ID; an ID that is not one of its child organizations matches nothing. The report leaves out child organizations with HIPAA readiness enabled, and naming one returns a 400 error. Requires an API key created at the parent organization level. Use `group_by[]=organization_id` to break out per-organization values.

  maxItems: 100

- `page: optional string`

  Opaque cursor from a previous response's `next_page` field.

- `"products[]": optional array of BetaAnalyticsUsageCostProductFilter`

  Product surfaces to include. Defaults to all products.

  maxItems: 100

  - `"chat"`

  - `"chat_cowork_unified"`

  - `"claude_code"`

  - `"claude_console"`

  - `"claude_design"`

  - `"claude_in_chrome"`

  - `"claude_meetings"`

  - `"claude_tag"`

  - `"cowork"`

  - `"managed_agents_api"`

  - `"message_batches_api"`

  - `"messages_api"`

  - `"office_agent"`

  - `"science"`

- `"rbac_group_ids[]": optional array of string`

  Filter to usage attributed to specific RBAC groups. Accepts tagged RBAC group IDs (`rbac_group_...`) or bare group UUIDs. A row matches when the user belonged to any of the listed groups on the (UTC) day the usage occurred; usage with no group attribution never matches.

  maxItems: 100

- `"service_tiers[]": optional array of BetaAnalyticsServiceTier`

  Filter to specific service tiers. Use `group_by[]=service_tier` to break out per-tier values.

  maxItems: 100

  - `"batch"`

  - `"flex"`

  - `"flex_discount"`

  - `"priority"`

  - `"priority_on_demand"`

  - `"standard"`

- `"session_ids[]": optional array of string`

  Filter to usage incurred by specific Claude Managed Agents sessions, by tagged session ID (`sesn_...`). Use `group_by[]=session_id` to break out per-session values.

  maxItems: 100

- `"slack_channel_ids[]": optional array of string`

  Filter to usage originating from specific Slack channels. Use `group_by[]=slack_channel_id` to break out per-channel values.

  maxItems: 100

- `"speeds[]": optional array of BetaAnalyticsSpeed`

  Filter to fast or standard inference mode. Use `group_by[]=speed` to break out per-mode values.

  maxItems: 100

  - `"fast"`

  - `"standard"`

- `tags: optional object`

  Filters by tag value. `tags[claude_project][cost_code][]=CC4410` matches the tags of the claude.ai Project the usage ran in. `tags[claude_apps][cost_code][]=CC4410` matches the value that `tags.claude_apps[cost_code]` shows in `group_by[]`. Values for one key combine with OR, and different keys combine with AND. An empty value matches usage with no value for that key. A request may hold at most 20 values across all keys. A filter's keys and values are part of the URL, so they can appear in request logs. For a parent organization's API key, or where the organization can't use these tags, a request with this filter gets a 400.

  - `claude_apps: optional map[array of string]`

  - `claude_project: optional map[array of string]`

- `time_bucket_width: optional BetaAnalyticsTimeBucketWidth`

  Time-bucket granularity. When set, rows are returned per time bucket (one per bucket and dimension combination with usage) and each row's `starting_at` and `ending_at` are that bucket's bounds; the time bucket counts toward `limit`. `ending_at` is required when `time_bucket_width` is set, and with `time_bucket_width="1m"` the range may span at most 24 hours, or 6 hours when `group_by[]` has `claude_project_id` or a tag. When omitted, each row aggregates the requested range with `starting_at` and `ending_at` each rounded down to the hour.

  - `"1d"`

  - `"1h"`

  - `"1m"`

- `"user_profile_ids[]": optional array of string`

  Filter to usage attributed to specific user profiles, by tagged user profile ID (`uprof_...`). Use `group_by[]=user_profile_id` to break out per-profile values.

  maxItems: 100

- `"workspace_ids[]": optional array of string`

  Filter to usage in specific workspaces, by tagged workspace ID (`wrkspc_...`). Use `group_by[]=workspace_id` to break out per-workspace values.

  maxItems: 100
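
The maximum date range depends on `time_bucket_width` and on whether the request groups by Project. The sketch below collects the limits stated on `ending_at`, `time_bucket_width`, and the `claude_project_id` row field into one lookup. The function name `max_range_hours` and the mode labels `none`, `only`, and `mixed` are hypothetical. It assumes the API key is not a parent organization's key, and that the general 31-day limit applies wherever no lower limit is stated.

```bash
# Hypothetical client-side check; the server remains the authority.
# $1: time_bucket_width (none, 1d, 1h, 1m)
# $2: Project grouping (labels invented for this sketch)
#     none  = no claude_project_id or tag in group_by[]
#     only  = only claude_project_id and/or Project tags
#     mixed = Project or Project tag plus another dimension
max_range_hours() {
  case "$2:$1" in
    # Assumption: 31 days (744 hours) where no lower limit is stated.
    none:none|none:1d|none:1h|only:none|only:1d) echo 744 ;;
    none:1m) echo 24 ;;
    only:1h|mixed:none|mixed:1d) echo 72 ;;   # 3 days
    only:1m) echo 6 ;;
    # mixed needs daily buckets or none, so mixed:1h and mixed:1m land here.
    *) echo "unsupported combination: $1 $2" >&2; return 1 ;;
  esac
}

max_range_hours 1h only   # 72
```

The sketch does not model the extra rules for `tags.claude_apps[<key>]` keys or the one-tag limit on hourly and per-minute buckets.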

#### Headers

- `"anthropic-version": optional string`

  The version of the Claude API you want to use.

  See [API versioning and version history](https://platform.claude.com/docs/en/api/versioning?sdk=http) for details.

- `"anthropic-beta": array of AnthropicBeta`

  This endpoint is in beta: requests must send `analytics-usage-cost-2026-08-24` in this header.

  - `string`

  - `"computer-use-2024-10-22"`

  - `"computer-use-2025-01-24"`

  - `"output-128k-2025-02-19"`

  - `"mcp-client-2025-04-04"`

  - `"mcp-client-2025-11-20"`

  - `"dev-full-thinking-2025-05-14"`

  - `"interleaved-thinking-2025-05-14"`

  - `"code-execution-2025-05-22"`

  - `"context-1m-2025-08-07"`

  - `"context-management-2025-06-27"`

  - `"model-context-window-exceeded-2025-08-26"`

  - `"fast-mode-2026-02-01"`

  - `"output-300k-2026-03-24"`

  - `"user-profiles-2026-03-24"`

  - `"user-profiles-2026-08-18"`

  - `"user-profiles-2026-09-04"`

  - `"advisor-tool-2026-03-01"`

  - `"managed-agents-2026-04-01"`

  - `"dreaming-2026-04-21"`

  - `"thinking-token-count-2026-05-13"`

  - `"server-side-fallback-2026-06-01"`

  - `"server-side-fallback-2026-07-01"`

  - `"fallback-credit-2026-06-01"`

  - `"fallback-credit-2026-07-01"`

  - `"agent-memory-2026-07-22"`

  - `"mid-conversation-tool-changes-2026-07-01"`

  - `"compact-2026-01-12"`

  - `"computer-use-2025-11-24"`

  - `"mcp-tunnels-2026-06-22"`

  - `"structured-outputs-2025-11-13"`

  - `"task-budgets-2026-03-13"`

  - `"thinking-display-updates-2026-08-18"`

  - `"mid-conversation-output-config-2026-07-01"`

  - `"thinking-binding-controls-2026-08-01"`

  - `"mid-conversation-system-clear-at-2026-08-21"`

  - `"compact-2026-09-04"`

  - `"inline-tools-2026-09-15"`

  - `"mcp-client-2026-09-15"`

  - `"ce-plugins-2026-09-01"`

  - `"spend-limit-reads-2026-09-26"`

  - `"telemetry-destinations-2026-08-11"`

  - `"webhooks-2026-10-07"`

  - `"admin-user-sign-out-2026-10-08"`

  - `"message-threads-2026-08-12"`

  - `"analytics-usage-cost-2026-08-24"`

  - `"experimental-claude-tag-2026-10-21"`

  - `"admin-ip-allowlist-2026-10-22"`

  - `"ce-claude-code-managed-settings-2026-10-06"`

  - `"ce-connectors-2026-09-16"`

  - `"ce-project-tags-2026-10-09"`

  - `"efs-2026-10-01"`

  - `"google-managed-data-controls-2026-09-01"`

  - `"mcp-client-2026-11-21"`

  - `"platform-efs-attestation-2026-11-05"`

  - `"resumption-2026-10-08"`

  - `"thinking-display-titles-2026-12-01"`

  - `"user-profiles-billing-2026-10-01"`
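
The sketch below sends the required beta header with two filters that accept an empty entry: `api_key_ids[]` and `tags`. The function names and the date range are hypothetical, `cost_code` and `CC4410` are the example values from the `tags` parameter, and the auth and version headers are assumed to match the other examples on this page.

```bash
# Hypothetical wrapper. Assumption: same auth and version headers as elsewhere.
# -g turns off curl's URL globbing so [ and ] are never treated as patterns.
usage_request() {
  curl -g -G https://api.anthropic.com/v1/organizations/analytics/usage \
      -H 'anthropic-version: 2026-10-21' \
      -H 'anthropic-beta: analytics-usage-cost-2026-08-24' \
      -H "Authorization: Bearer $ANTHROPIC_API_KEY" \
      --data-urlencode 'starting_at=2026-09-01T00:00:00Z' \
      --data-urlencode 'ending_at=2026-09-04T00:00:00Z' \
      "$@"
}

# Usage on key $1, plus usage no API key authenticated (the empty entry).
usage_for_key_or_keyless() {
  usage_request \
      --data-urlencode "api_key_ids[]=$1" \
      -d 'api_key_ids[]=' \
      --data-urlencode 'group_by[]=api_key_id'
}

# Usage tagged CC4410, or with no cost_code value, grouped by that tag.
usage_by_cost_code() {
  usage_request \
      --data-urlencode 'tags[claude_project][cost_code][]=CC4410' \
      -d 'tags[claude_project][cost_code][]=' \
      --data-urlencode 'group_by[]=tags.claude_project[cost_code]'
}
```

Note the two spellings: the filter uses `tags[claude_project][<key>][]`, while `group_by[]` uses `tags.claude_project[<key>]`.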

#### Returns

- `data: array of BetaAnalyticsUsageItem`

  Rows for this page, in the order set by `order_by` and `order`: one per combination of the `group_by[]` dimensions (and per time bucket, when `time_bucket_width` is set) with usage or cost in the range, or a single row when neither is set. Rows split out by `cost_type` or `token_type` (cost endpoint only) stay adjacent and are ranked as one unit.

  - `ending_at: string`

    End of the period this row covers (exclusive), as an RFC 3339 UTC timestamp: the end of the row's time bucket when a time-bucket width is set; otherwise the requested `ending_at` (or, when omitted, the earlier of now and `starting_at` plus 31 days) rounded down to the hour, because without a time bucket the report covers whole hours.

    format: date-time

  - `group: BetaAnalyticsUsageGroup`

    The dimension values this row's usage is broken out by.

    - `actor: BetaAnalyticsActor or null`

      The identity the usage is attributed to: the user if one is attributed, else the service account, else the federated (cloud-platform) identity, else the API key. Populated only when `actor` is in `group_by[]`; null for usage with no attributable identity, and for users' and federated identities' usage when the reader is a member who can see only some workspaces. Identities the server cannot render are also null, and each distinct one keeps its own row.

      - `BetaAnalyticsReportUserActor object`

        - `type: "user_actor"`

          Actor type. Always `"user_actor"`.

        - `deleted: boolean`

          True when the account has been deleted, or when the user is no longer a member of the organization or its associated organizations (for example, their membership was removed or they were deprovisioned via your identity provider). `email_address` and `name` follow the rules described on those fields. The `user_id` is still populated for reconciliation.

        - `email_address: string or null`

          The user's current email address, including for most users who are no longer members of the organization. Null when the account has been deleted and for system-minted service accounts. Can also be withheld (null) for a user who is no longer a member.

        - `name: string or null`

          The user's current full name. `"Deleted User"` when the account has been deleted, or when the user is no longer a member and the organization hides removed users' names. Otherwise null when the user has not set one, or when `email_address` is withheld.

        - `user_id: string`

          Tagged user ID.

      - `BetaAnalyticsServiceAccountActor object`

        - `type: "service_account_actor"`

        - `service_account_id: string`

          Tagged service account ID.

      - `BetaAnalyticsFederatedActor object`

        - `type: "federated_actor"`

        - `provider: BetaAnalyticsFederatedActorProvider`

          The trusted provider that asserted the caller's identity.

          - `BetaAnalyticsFederatedActorAWSProvider object`

            - `type: "aws"`

            - `account_id: string`

              The AWS account the organization is bound to.

            - `signed_principal: string`

              The AWS-signed ARN of the IAM principal that made the requests.

          - `BetaAnalyticsFederatedActorAzureProvider object`

            - `type: "azure"`

            - `subscription_id: string`

              The Azure subscription the organization is bound to.

          - `BetaAnalyticsFederatedActorGCPProvider object`

            - `type: "gcp"`

            - `project_number: string`

              The Google Cloud project the organization is bound to.

          - `BetaAnalyticsFederatedActorOIDCProvider object`

            - `type: "oidc"`

            - `issuer: string or null`

              The federation issuer's URL.

        - `subject: string or null`

          The provider's identifier for the caller: on `aws`, the IAM principal ARN (one role is one actor across its sessions); on `gcp`, the caller's IAM principal identifier as Google Cloud reports it, such as `serviceAccount:<email>`, `user:<email>`, or a `principal://...` URI.

      - `BetaAnalyticsAPIActor object`

        - `type: "api_actor"`

        - `api_key_id: string`

          Tagged API key ID.

    - `actor_type: BetaAnalyticsActorType or null`

      Kind of identity the usage is attributed to; matches `actor.type` when `actor` is set. Populated only when `actor_type` is in `group_by[]`.

      - `"api_actor"`

      - `"federated_actor"`

      - `"service_account_actor"`

      - `"user_actor"`

    - `agent_id: string or null`

      Claude Managed Agents agent whose session incurred the usage. Populated only when `agent_id` is in `group_by[]`; null for usage outside a managed session.

    - `api_key_id: string or null`

      API key that authenticated the requests, as a tagged API key ID, whichever identity `actor` resolves to. Populated only when `api_key_id` is in `group_by[]`; null for usage not authenticated by an API key.

    - `claude_project_id: string or null`

      claude.ai Project the usage ran in, as its Project ID (for example `claude_proj_...` or `chan_...`), never the Project name. Claude Enterprise organizations only: where the organization can't use this dimension, a request that groups or filters by it returns a 400 error. Null unless `claude_project_id` is in `group_by[]`; also null for usage outside a Project, for products that do not record a Project, for most usage from before Project IDs were captured, and for some usage that had no Project assigned when it ran. Grouping by it cannot be combined with `group_by[]=rbac_group_id` or the `rbac_group_ids[]` filter.

      When a request groups only by it, by Project tags, or by both (on `/cost`, `cost_type` and `token_type` don't count as other dimensions), the date range may span at most 3 days with `time_bucket_width` "1h" and at most 6 hours with "1m". A parent organization's API key can group by it only with daily buckets or none, and can't group by a Project tag.

      Grouping by it or by a Project tag together with any other dimension needs daily buckets or none, an `ending_at`, and a date range of at most 3 days; a parent organization's API key can't group that way.

    - `claude_tag_category: BetaAnalyticsClaudeTagCategory or null`

      Claude Tag (Claude in Slack) spend category: `engaged` (a person addressed Claude in a channel or thread), `proactive` (Claude responded without being addressed), `scheduled` (a scheduled routine ran), `monitoring` (Claude watching a channel it was asked to monitor), or `dm` (direct messages with Claude). Populated only when `claude_tag_category` is in `group_by[]`; null for usage that is not Claude Tag. New categories may be added over time.

      - `"dm"`

      - `"engaged"`

      - `"monitoring"`

      - `"proactive"`

      - `"scheduled"`

    - `claude_tag_user_id: string or null`

      Slack user ID (for example `U0123ABCDEF`) of the member the Claude Tag (Claude in Slack) usage is attributed to, not a claude.ai user ID. Populated only when `claude_tag_user_id` is in `group_by[]`; null for usage that is not Claude Tag and for Claude Tag usage that is not attributed to a single user (for example `monitoring`, and `proactive` usage Claude initiated), so per-user rows can sum to less than the Claude Tag total. Cannot be combined with `group_by[]=rbac_group_id` or the `rbac_group_ids[]` filter.

    - `context_window: BetaAnalyticsContextWindow or null`

      Context-window pricing tier of the usage or cost. Null unless `context_window` is in `group_by[]`; it can also be null on grouped rows with no context-window tier, such as code execution.

      - `"0-200k"`

      - `"200k-1M"`

    - `deployment_id: string or null`

      Deployment that started the Claude Managed Agents session. Populated only when `deployment_id` is in `group_by[]`; null for usage outside a managed session and for sessions no deployment started.

    - `environment_id: string or null`

      Claude Managed Agents environment the session ran in. Populated only when `environment_id` is in `group_by[]`; null for usage outside a managed session.

    - `inference_geo: BetaAnalyticsUsageCostInferenceGeo or null`

      Inference region of the usage or cost. Null unless `inference_geo` is in `group_by[]`; it can also be null on grouped rows where the region is not set (the rows that `inference_geos[]=not_available` matches).

      - `"global"`

      - `"us"`

    - `model: string or null`

      Model that produced the usage or cost, as a model name in the form the `models[]` filter accepts (for example, `claude-opus-5-5`). Null unless `model` is in `group_by[]`; it can also be null on grouped rows whose usage or cost is not attributed to a specific model, such as code execution or some flat fees.

    - `organization_id: string or null`

      UUID of the child organization the usage belongs to, on a parent organization's report across its children. Null unless `organization_id` is in `group_by[]`.

    - `product: string or null`

      Product surface that produced the usage or cost. Null unless `product` is in `group_by[]`; it can also be null on grouped rows whose usage cannot be attributed to a known surface. Values include `chat`, `claude_code`, `cowork`, `office_agent`, `claude_in_chrome`, `claude_design`, `claude_tag`, `chat_cowork_unified`, `claude_meetings`, `science`, and `cc_security_autopatch`. Some unattributed usage is reported as `other`.

      `claude_tag` is Claude Tag, the Claude product in Slack.

      `chat_cowork_unified` is Chat and Cowork unified (Cowork's features inside claude.ai chat). Chat and Cowork usage by a member who has it turned on is reported under this value instead of `chat` or `cowork`. It is accepted as a filter only where Chat and Cowork unified is available.

      `claude_meetings` is work that Claude Meetings runs for the organization rather than for a user account. Some of that work is reported under `claude_code` instead, including work from before the organization's reports began to show `claude_meetings`. Other Claude Meetings usage, such as Claude using a member's connectors in a meeting, is reported as the member's own usage and not under `claude_meetings`.

      `science` is Claude Science. Use of the Claude Science plugin in chat and Cowork can be reported under `chat`, `cowork`, or `chat_cowork_unified` instead.

      `cc_security_autopatch` is work that Claude Security runs for the organization.

    - `rbac_group_id: string or null`

      RBAC group (team) the usage is attributed to, as a tagged `rbac_group_...` ID. The activity resources use the same form for this key, so a team has one ID across resources, and the ID can be passed back as an `rbac_group_ids[]` filter value. Populated only when `rbac_group_id` is in `group_by[]`.

      A user in several groups contributes their full usage to each of those groups' rows, so the named-group rows overlap and their sum can exceed the organization total. A null value is the single unassigned row: users in no group on that (UTC) day. For the true organization total, run the same query without `group_by[]`.

    - `service_tier: BetaAnalyticsServiceTier or null`

      Service tier the usage was served at. Populated only when `service_tier` is in `group_by[]`; null for usage with no service tier (for example, code execution).

      - `"batch"`

      - `"flex"`

      - `"flex_discount"`

      - `"priority"`

      - `"priority_on_demand"`

      - `"standard"`

    - `session_id: string or null`

      Claude Managed Agents session that incurred the usage. Populated only when `session_id` is in `group_by[]`; null for usage outside a managed session.

    - `slack_channel_id: string or null`

      Slack channel the usage originated from. Populated only when `slack_channel_id` is in `group_by[]`; null for usage outside Slack, for some Claude Tag usage that has no channel recorded, and for usage recorded before channel attribution was enabled.

    - `speed: BetaAnalyticsSpeed or null`

      Inference speed mode of the usage or cost: `fast` or `standard`. Null unless `speed` is in `group_by[]`.

      - `"fast"`

      - `"standard"`

    - `tags: map[map[string]] or null`

      The row's value for each tag in `group_by[]`, under its namespace, as in `{"claude_project": {"cost_code": "CC4410"}}`. A value is null for usage with no value for that key. Keys match ignoring case, so a row's key can differ in case from the key you sent. Under `claude_apps`, a value that isn't one of the key's values shows as `anthropic:unknown:<id>`, where `<id>` is the value's ID, or as `anthropic:unknown` if it has no ID. You can filter on these labels. Null unless a tag is in `group_by[]`.

    - `user_profile_id: string or null`

      User profile the usage was attributed to, as a tagged `uprof_` ID. Populated only when `user_profile_id` is in `group_by[]`; null for usage that named no profile.

    - `workspace_id: string or null`

      Workspace the usage occurred in, as a tagged workspace ID, including a Claude Platform organization's default workspace. Populated only when `workspace_id` is in `group_by[]`; null for usage in a Claude Enterprise organization's default workspace, which is its only workspace.

  - `starting_at: string`

    Start of the period this row covers (inclusive), as an RFC 3339 UTC timestamp: the start of the row's time bucket when a time-bucket width is set, otherwise the requested `starting_at` rounded down to the hour.

    format: date-time

  - `usage: BetaAnalyticsUsageMetrics`

    Token usage for this row.

    - `cache_creation: BetaCacheCreation`

      The number of input tokens used to create cache entries, broken out by cache lifetime.

      - `ephemeral_1h_input_tokens: number`

        The number of input tokens used to create the 1-hour cache entry.

        default: 0, minimum: 0

      - `ephemeral_5m_input_tokens: number`

        The number of input tokens used to create the 5-minute cache entry.

        default: 0, minimum: 0

    - `cache_read_input_tokens: number`

      The number of input tokens read from the cache.

    - `output_tokens: number`

      The number of output tokens generated.

    - `requests: number or null`

      Number of API requests in this row's scope. For sandbox (code-execution) events, this counts execution spans rather than HTTP requests; these rows have `product: null`.

    - `server_tool_use: BetaAnalyticsServerToolUse`

      Server-side tool usage metrics.

      - `web_search_requests: number`

        The number of web search requests made.

    - `total_tokens: number`

      Total token count across all token types. This is the value the default `order_by` (`total_tokens`) sorts on.

    - `uncached_input_tokens: number`

      The number of uncached input tokens processed.

- `data_refreshed_at: string or null`

  RFC 3339 timestamp of the export this response was served from. Null when no export yet covers any part of the requested range, in which case `data` is empty. Data beyond this watermark is incomplete; for stable results, set `ending_at` to this value or earlier.

  Data is typically refreshed every 4 hours. Values can be revised as late events arrive and reconciliation runs, until about 7 days after the end of the calendar month the usage falls in; for example, values for October 1 can change until about November 7.

  format: date-time

- `has_more: boolean`

  Whether another page is available. When true, pass `next_page` as the `page` parameter to fetch it.

- `next_page: string or null`

  Opaque cursor for the next page, or null when `has_more` is false. Pass it as the `page` parameter, keeping the other parameters unchanged. A cursor can expire after the underlying data refreshes; the request then returns HTTP 410 and pagination must restart from the first page.
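The pagination rules for `has_more` and `next_page` can be sketched as a loop that follows the cursor and starts over on HTTP 410. This is a minimal sketch, assuming `curl` and `jq` are installed; the function name `fetch_all_usage`, the grouping by `model`, and the cap of 3 restarts are illustrative choices, not part of the API.

```bash
# Hypothetical helper: print every usage row in a range, one JSON object per line.
# Usage: fetch_all_usage STARTING_AT ENDING_AT
fetch_all_usage() {
  start=$1
  end=$2
  rows=$(mktemp)
  body=$(mktemp)
  page=""
  restarts=0

  while :; do
    # Keep every parameter except `page` identical between requests.
    set -- --data-urlencode "starting_at=$start" \
           --data-urlencode "ending_at=$end" \
           -d 'group_by[]=model'
    if [ -n "$page" ]; then
      set -- "$@" --data-urlencode "page=$page"
    fi

    status=$(curl -sS -G https://api.anthropic.com/v1/organizations/analytics/usage \
        -H 'anthropic-version: 2026-10-21' \
        -H 'anthropic-beta: analytics-usage-cost-2026-08-24' \
        -H "Authorization: Bearer $ANTHROPIC_API_KEY" \
        -o "$body" -w '%{http_code}' "$@")

    # Expired cursor: discard collected rows and restart (assumed cap: 3 restarts).
    if [ "$status" = 410 ] && [ "$restarts" -lt 3 ]; then
      : > "$rows"
      page=""
      restarts=$((restarts + 1))
      continue
    fi

    # Any other non-200 status: show the error body and give up.
    if [ "$status" != 200 ]; then
      cat "$body" >&2
      rm -f "$rows" "$body"
      return 1
    fi

    jq -c '.data[]' "$body" >> "$rows"
    [ "$(jq -r '.has_more' "$body")" = true ] || break
    page=$(jq -r '.next_page' "$body")
  done

  cat "$rows"
  rm -f "$rows" "$body"
}
```

For example, `fetch_all_usage 2026-09-01T00:00:00Z 2026-10-01T00:00:00Z`. Rows are buffered in a temporary file so that a restart does not emit duplicates or mix rows from before and after a refresh.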

#### Errors

Any method can also return the general [HTTP errors](https://platform.claude.com/docs/en/api/errors?sdk=http).

Each code below is the value of `error.details.error_code` in the response body.

- `cmek_key_disabled` (HTTP status 400)

  The workspace's customer-managed encryption key is disabled or revoked. Re-enable the key, then retry.
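A client can branch on `error.details.error_code` rather than on the HTTP status alone, since other failures also return 400. A minimal sketch, assuming `jq` is installed; the helper names and message text are illustrative.

```bash
# Hypothetical helper: read an error body on stdin and print its error code,
# or nothing when the body has no `error.details.error_code`.
error_code() {
  jq -r '.error.details.error_code // empty'
}

# Hypothetical helper: map an error code to a next step.
explain_error() {
  case $1 in
    cmek_key_disabled) echo "Re-enable the encryption key, then retry." ;;
    *)                 echo "See the general HTTP errors." ;;
  esac
}
```

With an error body saved to a file (here called `response.json`), run `explain_error "$(error_code < response.json)"`.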

#### Example

```bash
curl -G https://api.anthropic.com/v1/organizations/analytics/usage \
    -H 'anthropic-version: 2026-10-21' \
    -H 'anthropic-beta: analytics-usage-cost-2026-08-24' \
    -H "Authorization: Bearer $ANTHROPIC_API_KEY" \
    -d 'starting_at=2026-09-01T00:00:00Z'
```

##### Response (200)

```json
{
  "data": [
    {
      "ending_at": "2026-10-01T00:00:00Z",
      "group": {
        "actor": {
          "deleted": false,
          "email_address": "user@example.com",
          "name": "Jane Doe",
          "type": "user_actor",
          "user_id": "user_01WxYzAbCdEfGhJkMnPqRsTu"
        },
        "actor_type": "user_actor",
        "agent_id": "agent_01VHd3EAGJ6PLkP9LM7DDu3f",
        "api_key_id": "apikey_01BcDeFgHjKmNpQrStUvWxYz",
        "claude_project_id": "claude_proj_01Nm7PqRsTuVwXyZaBcDeFgH",
        "claude_tag_category": "dm",
        "claude_tag_user_id": "U0123ABCDEF",
        "context_window": "0-200k",
        "deployment_id": "depl_01JFC6ihzZHtAuyHsaENdJhY",
        "environment_id": "env_017oTjuGedHtjhJauVC5xGJD",
        "inference_geo": "global",
        "model": "claude-opus-5-5",
        "organization_id": "12345678-1234-5678-1234-567812345678",
        "product": "chat",
        "rbac_group_id": "rbac_group_012rppKaSVsmTo6NqRDXQXNF",
        "service_tier": "standard",
        "session_id": "sesn_0187kPDyNCwibNNvfaPEApCJ",
        "slack_channel_id": "C0123ABCDEF",
        "speed": "fast",
        "tags": {
          "foo": {
            "foo": "string"
          }
        },
        "user_profile_id": "uprof_01M33NeYUQK2WV9PpYcsPHLi",
        "workspace_id": "wrkspc_01AbCdEfGhJkLmNpQrStUvWx"
      },
      "starting_at": "2026-09-01T00:00:00Z",
      "usage": {
        "cache_creation": {
          "ephemeral_1h_input_tokens": 0,
          "ephemeral_5m_input_tokens": 0
        },
        "cache_read_input_tokens": 3200000,
        "output_tokens": 891000,
        "requests": 128,
        "server_tool_use": {
          "web_search_requests": 10
        },
        "total_tokens": 5375500,
        "uncached_input_tokens": 1284500
      }
    }
  ],
  "data_refreshed_at": "2026-10-01T04:02:11Z",
  "has_more": true,
  "next_page": "next_page"
}
```
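As a quick check on how `total_tokens` relates to the other counts, the sketch below adds up the token fields from this response. It assumes "all token types" means exactly these five fields, which matches the numbers shown here.

```bash
# Token counts copied from the example response.
uncached_input=1284500
cache_read=3200000
cache_creation_1h=0
cache_creation_5m=0
output=891000

# Assumption: total_tokens is the plain sum of these five fields.
total=$((uncached_input + cache_read + cache_creation_1h + cache_creation_5m + output))
echo "$total"  # 5375500
```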

#### Example (Claude Platform on AWS)

```bash
curl -G "https://aws-external-anthropic.$AWS_REGION.api.aws/v1/organizations/analytics/usage" \
    -H 'anthropic-version: 2026-10-21' \
    -H 'anthropic-beta: analytics-usage-cost-2026-08-24' \
    --aws-sigv4 "aws:amz:$AWS_REGION:aws-external-anthropic" \
    --user "$AWS_ACCESS_KEY_ID:$AWS_SECRET_ACCESS_KEY" \
    -H "x-amz-security-token: $AWS_SESSION_TOKEN" \
    -H "anthropic-workspace-id: $ANTHROPIC_AWS_WORKSPACE_ID" \
    -d 'starting_at=2026-09-01T00:00:00Z'
```

#### Example (Google Cloud, Anthropic managed)

```bash
curl -G "https://claude.googleapis.com/v1/projects/$ANTHROPIC_GOOGLE_CLOUD_PROJECT/locations/global/claudeOrganization/invoke/v1/organizations/analytics/usage" \
    -H 'anthropic-version: 2026-10-21' \
    -H 'anthropic-beta: analytics-usage-cost-2026-08-24' \
    -H "Authorization: Bearer $(gcloud auth application-default print-access-token)" \
    -d 'starting_at=2026-09-01T00:00:00Z'
```

## Analytics › Cost

### Get Cost By Dimension

**GET** `/v1/organizations/analytics/cost`

Get cost in USD across a date range, broken out by dimension.

Returns one row per combination of the requested `group_by[]`
dimensions (and time bucket, when `time_bucket_width` is set) that has
cost in the range, ranked by spend or ordered by time bucket; every
combination is returned across pages. With no `group_by[]` and no
`time_bucket_width`, a single row aggregates the whole range. Includes
all cost, whether or not it is attributable to a seat user.

Requires an API key with the `read:analytics` scope, or an Admin API key.

This endpoint is in beta and is not available to organizations with HIPAA
readiness enabled: their API requests return a 400 error. A parent
organization's report across its child organizations leaves out the child
organizations that have HIPAA readiness enabled. If the parent has child
organizations and all of them have HIPAA readiness enabled, the request
returns a 400 error.
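To show how a dimension and a time bucket combine, the sketch below requests one row per model per day, oldest day first, and converts an amount to dollars (`amount` is returned in fractional cents). It assumes the same version, beta, and authorization headers as the usage examples; the function names are illustrative.

```bash
# Hypothetical helper: one cost row per (day, model) pair, oldest day first.
# Usage: daily_cost_by_model STARTING_AT ENDING_AT
daily_cost_by_model() {
  # `ending_at` is required because `time_bucket_width` is set.
  curl -sS -G https://api.anthropic.com/v1/organizations/analytics/cost \
      -H 'anthropic-version: 2026-10-21' \
      -H 'anthropic-beta: analytics-usage-cost-2026-08-24' \
      -H "Authorization: Bearer $ANTHROPIC_API_KEY" \
      --data-urlencode "starting_at=$1" \
      --data-urlencode "ending_at=$2" \
      -d 'group_by[]=model' \
      -d 'time_bucket_width=1d' \
      -d 'order_by=time' \
      -d 'order=asc'
}

# Hypothetical helper: fractional cents to USD, rounded to 2 decimals for display.
cents_to_usd() {
  awk -v cents="$1" 'BEGIN { printf "%.2f\n", cents / 100 }'
}

cents_to_usd 12345.678  # 123.46
```

`awk` uses floating point, which is adequate for display; for reconciliation, parsing the `amount` string with a decimal type is the safer choice.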

#### Query parameters

- `starting_at: string`

  Start of range, inclusive, as an RFC 3339 timestamp with a time zone. Must be no earlier than 2026-01-01T00:00:00Z and, on the first page, must fall on a UTC day no more than 456 days before the current UTC day.

  format: date-time

- `"actor_ids[]": optional array of string`

  Filter to usage attributed to specific identities, by tagged ID: a `user_...`, `svac_...` (service account), or `apikey_...` ID. An `apikey_` entry matches only usage attributed to the key itself, not usage on that key attributed to a user or service account (use `api_key_ids[]` for every request a key authenticated). Federated identities have no tagged ID; select them with `actor_types[]`. Use `group_by[]=actor` to break out per-identity values.

  maxItems: 100

- `"actor_types[]": optional array of BetaAnalyticsActorType`

  Filter to usage attributed to specific kinds of identity. Use `group_by[]=actor_type` to break out per-kind values.

  maxItems: 100

  - `"api_actor"`

  - `"federated_actor"`

  - `"service_account_actor"`

  - `"user_actor"`

- `"agent_ids[]": optional array of string`

  Filter to usage incurred by sessions of specific Claude Managed Agents agents. Use `group_by[]=agent_id` to break out per-agent values.

  maxItems: 100

- `"api_key_ids[]": optional array of string`

  Filter to usage authenticated by specific API keys, by tagged API key ID (`apikey_...`), whichever identity the usage is attributed to. Include an empty entry (`api_key_ids[]=`) to also match usage that no API key authenticated. Use `group_by[]=api_key_id` to break out per-key values; usage without a key has a null `api_key_id`.

  maxItems: 100

- `"claude_project_ids[]": optional array of string`

  Filter to usage in specific claude.ai Projects, by Project ID (for example `claude_proj_...` or `chan_...`), matched exactly. Usage outside a Project never matches. Use `group_by[]=claude_project_id` to break out per-Project values.

  maxItems: 100

- `"claude_tag_categories[]": optional array of BetaAnalyticsClaudeTagCategory`

  Filter to Claude Tag (Claude in Slack) usage in specific spend categories. Usage with no category never matches. Use `group_by[]=claude_tag_category` to break out per-category values.

  maxItems: 100

  - `"dm"`

  - `"engaged"`

  - `"monitoring"`

  - `"proactive"`

  - `"scheduled"`

- `"claude_tag_user_ids[]": optional array of string`

  Filter to Claude Tag (Claude in Slack) usage attributed to specific Slack users, by Slack user ID (for example `U0123ABCDEF`), not claude.ai user ID. Usage that is not Claude Tag, and Claude Tag usage not attributed to a single user, never matches. Use `group_by[]=claude_tag_user_id` to break out per-user values.

  maxItems: 100

- `"context_windows[]": optional array of BetaAnalyticsContextWindow`

  Filter to specific context-window pricing tiers. Use `group_by[]=context_window` to break out per-tier values.

  maxItems: 100

  - `"0-200k"`

  - `"200k-1M"`

- `"deployment_ids[]": optional array of string`

  Filter to usage incurred by Claude Managed Agents sessions that specific deployments started. Use `group_by[]=deployment_id` to break out per-deployment values.

  maxItems: 100

- `ending_at: optional string`

  End of range, exclusive. Required when `time_bucket_width` is set. Without `time_bucket_width`, defaults to the earlier of now and `starting_at` + 31 days. The range may span at most 31 days. With `claude_project_id` or a tag in `group_by[]`, the limit can be lower and `ending_at` can be required: see the `claude_project_id` row field and `group_by[]`. A `starting_at` or `ending_at` in the last second of a minute, such as 23:59:59, counts as the start of the next minute.

  format: date-time

- `"environment_ids[]": optional array of string`

  Filter to usage incurred by Claude Managed Agents sessions that ran in specific environments. Use `group_by[]=environment_id` to break out per-environment values.

  maxItems: 100

- `exclude_deleted_users: optional boolean`

  If true, omit rows whose `actor` is a `user_actor` with `deleted: true`. Requires `group_by[]=actor`. Rows for other actor types, and rows whose `actor` is null, are always kept. A page may contain fewer than `limit` rows; use `has_more` and `next_page` to paginate as usual.

  default: false

- `"group_by[]": optional array of BetaAnalyticsCostGroupBy or string`

  Dimensions to break cost out by (at most 5, not counting `cost_type` and `token_type`). Returns one row per combination of their values with cost in the range (and per time bucket, when `time_bucket_width` is set); every combination is returned across pages rather than a capped top set. When omitted, a single row aggregates the whole range.

  `cost_type` and `token_type` do not count toward `limit`. `cost_type` returns one row per cost component (tokens, web search, code execution, and `session_usage`, which is Claude Managed Agents session time). `token_type` returns one row per token type, each with `cost_type: "tokens"`. Combining both returns the per-token-type rows plus the web-search, code-execution, and session-usage rows.

  Also takes up to 5 claude.ai Project tags, as `tags.claude_project[<key>]`, such as `tags.claude_project[cost_code]`; these don't count toward the 5 dimensions. `tags.claude_apps[<key>]` tags work the same way, and the two kinds share the limit of 5 tags. A `tags.claude_apps[<key>]` tag shows the chat's or session's value for usage with no `claude_project_id`, and otherwise the Project's value. If the Project has no value for the key, the tag is null. A value set on a chat or session while it's in that Project may or may not count.

  With `time_bucket_width` set to `1h` or `1m`, `group_by[]` takes only 1 tag. Grouping by a tag has the date-range limits given on the `claude_project_id` row field, and cannot be combined with `group_by[]=rbac_group_id` or the `rbac_group_ids[]` filter. For those date-range limits, one `tags.claude_apps[<key>]` key counts as grouping by Project. Combined with `claude_project_id`, it needs daily buckets or none. Combined with a Project tag or another `tags.claude_apps[<key>]` key, it counts as another dimension for those limits, though not toward the 5 dimensions.

  For a parent organization's API key, or where the organization can't use these tags, a request that groups by one returns a 400 error.

  maxItems: 100

  - `BetaAnalyticsCostGroupBy = "actor" or "actor_type" or "agent_id" or 20 more`

    - `"actor"`

    - `"actor_type"`

    - `"agent_id"`

    - `"api_key_id"`

    - `"claude_project_id"`

    - `"claude_tag_category"`

    - `"claude_tag_user_id"`

    - `"context_window"`

    - `"cost_type"`

    - `"deployment_id"`

    - `"environment_id"`

    - `"inference_geo"`

    - `"model"`

    - `"organization_id"`

    - `"product"`

    - `"rbac_group_id"`

    - `"service_tier"`

    - `"session_id"`

    - `"slack_channel_id"`

    - `"speed"`

    - `"token_type"`

    - `"user_profile_id"`

    - `"workspace_id"`

  - `string`

- `"inference_geos[]": optional array of BetaAnalyticsInferenceGeoFilter`

  Filter to specific inference regions. `not_available` matches rows where the region is unset. Use `group_by[]=inference_geo` to break out per-region values.

  maxItems: 100

  - `"global"`

  - `"not_available"`

  - `"us"`

- `limit: optional number`

  Number of rows per page (1 to 1000, default 20). Rows split out by `cost_type` or `token_type` (cost endpoint only) do not count toward this limit, so `data` can hold more than `limit` rows.

  default: 20, minimum: 1, maximum: 1000

- `"models[]": optional array of string`

  Models to include. Defaults to all models. Use `group_by[]=model` to break out per-model values.

  maxItems: 100

- `order: optional BetaAnalyticsUsageCostSortOrder`

  Sort direction of the `order_by` metric, or of the time buckets when `order_by` is `time` and `time_bucket_width` is set. Defaults to `desc`.

  - `"asc"`

  - `"desc"`

- `order_by: optional BetaAnalyticsCostOrderBy`

  Row order. A metric ranks rows by that metric in the `order` direction. `time` orders rows by time bucket in the `order` direction (newest first by default) and, within a bucket, by `amount`, highest first. `time` takes effect only with `time_bucket_width`; without it, `time` is the same as `amount`. Defaults to `amount`.

  - `"amount"`

  - `"list_amount"`

  - `"time"`

- `"organization_ids[]": optional array of string`

  Filter a parent organization's report to specific child organizations, by organization UUID or `org_` ID; an ID that is not one of its child organizations matches nothing. The report leaves out child organizations with HIPAA readiness enabled, and naming one returns a 400 error. Requires an API key created at the parent organization level. Use `group_by[]=organization_id` to break out per-organization values.

  maxItems: 100

- `page: optional string`

  Opaque cursor from a previous response's `next_page` field.

- `"products[]": optional array of BetaAnalyticsUsageCostProductFilter`

  Product surfaces to include. Defaults to all products. Use `group_by[]=product` to break out per-product values.

  maxItems: 100

  - `"chat"`

  - `"chat_cowork_unified"`

  - `"claude_code"`

  - `"claude_console"`

  - `"claude_design"`

  - `"claude_in_chrome"`

  - `"claude_meetings"`

  - `"claude_tag"`

  - `"cowork"`

  - `"managed_agents_api"`

  - `"message_batches_api"`

  - `"messages_api"`

  - `"office_agent"`

  - `"science"`

- `"rbac_group_ids[]": optional array of string`

  Filter to usage attributed to specific RBAC groups. Accepts tagged RBAC group IDs (`rbac_group_...`) or bare group UUIDs. A row matches when the user belonged to any of the listed groups on the (UTC) day the usage occurred; usage with no group attribution never matches.

  maxItems: 100

- `"service_tiers[]": optional array of BetaAnalyticsServiceTier`

  Filter to specific service tiers. Use `group_by[]=service_tier` to break out per-tier values.

  maxItems: 100

  - `"batch"`

  - `"flex"`

  - `"flex_discount"`

  - `"priority"`

  - `"priority_on_demand"`

  - `"standard"`

- `"session_ids[]": optional array of string`

  Filter to usage incurred by specific Claude Managed Agents sessions, by tagged session ID (`sesn_...`). Use `group_by[]=session_id` to break out per-session values.

  maxItems: 100

- `"slack_channel_ids[]": optional array of string`

  Filter to usage originating from specific Slack channels. Use `group_by[]=slack_channel_id` to break out per-channel values.

  maxItems: 100

- `"speeds[]": optional array of BetaAnalyticsSpeed`

  Filter to fast or standard inference mode. Use `group_by[]=speed` to break out per-mode values.

  maxItems: 100

  - `"fast"`

  - `"standard"`

- `tags: optional object`

  Filters by tag value. `tags[claude_project][cost_code][]=CC4410` matches the tags of the claude.ai Project the usage ran in. `tags[claude_apps][cost_code][]=CC4410` matches the value that `tags.claude_apps[cost_code]` shows in `group_by[]`.

  Values for one key combine with OR, and different keys combine with AND. An empty value matches usage with no value for that key. A request may hold at most 20 values across all keys.

  A filter's keys and values are part of the URL, so they can appear in request logs. For a parent organization's API key, or where the organization can't use these tags, a request with this filter gets a 400.

  - `claude_apps: optional map[array of string]`

  - `claude_project: optional map[array of string]`

- `time_bucket_width: optional BetaAnalyticsTimeBucketWidth`

  Time-bucket granularity. When set, rows are returned per time bucket (one per bucket and dimension combination with usage), each row's `starting_at` and `ending_at` are that bucket's bounds, and each per-bucket row counts toward `limit`. `ending_at` is required when `time_bucket_width` is set. With `time_bucket_width="1m"`, the range may span at most 24 hours, or 6 hours when `group_by[]` has `claude_project_id` or a tag. When omitted, each row aggregates the requested range with `starting_at` and `ending_at` each rounded down to the hour.

  - `"1d"`

  - `"1h"`

  - `"1m"`

- `"user_profile_ids[]": optional array of string`

  Filter to usage attributed to specific user profiles, by tagged user profile ID (`uprof_...`). Use `group_by[]=user_profile_id` to break out per-profile values.

  maxItems: 100

- `"workspace_ids[]": optional array of string`

  Filter to usage in specific workspaces, by tagged workspace ID (`wrkspc_...`). Use `group_by[]=workspace_id` to break out per-workspace values.

  maxItems: 100

#### Headers

- `"anthropic-version": optional string`

  The version of the Claude API you want to use.

  Read more about [versioning and our version history](https://platform.claude.com/docs/en/api/versioning?sdk=http).

- `"anthropic-beta": array of AnthropicBeta`

  This endpoint is in beta: requests must send `analytics-usage-cost-2026-08-24` in this header.

  - `string`

  - `"computer-use-2024-10-22"`

  - `"computer-use-2025-01-24"`

  - `"output-128k-2025-02-19"`

  - `"mcp-client-2025-04-04"`

  - `"mcp-client-2025-11-20"`

  - `"dev-full-thinking-2025-05-14"`

  - `"interleaved-thinking-2025-05-14"`

  - `"code-execution-2025-05-22"`

  - `"context-1m-2025-08-07"`

  - `"context-management-2025-06-27"`

  - `"model-context-window-exceeded-2025-08-26"`

  - `"fast-mode-2026-02-01"`

  - `"output-300k-2026-03-24"`

  - `"user-profiles-2026-03-24"`

  - `"user-profiles-2026-08-18"`

  - `"user-profiles-2026-09-04"`

  - `"advisor-tool-2026-03-01"`

  - `"managed-agents-2026-04-01"`

  - `"dreaming-2026-04-21"`

  - `"thinking-token-count-2026-05-13"`

  - `"server-side-fallback-2026-06-01"`

  - `"server-side-fallback-2026-07-01"`

  - `"fallback-credit-2026-06-01"`

  - `"fallback-credit-2026-07-01"`

  - `"agent-memory-2026-07-22"`

  - `"mid-conversation-tool-changes-2026-07-01"`

  - `"compact-2026-01-12"`

  - `"computer-use-2025-11-24"`

  - `"mcp-tunnels-2026-06-22"`

  - `"structured-outputs-2025-11-13"`

  - `"task-budgets-2026-03-13"`

  - `"thinking-display-updates-2026-08-18"`

  - `"mid-conversation-output-config-2026-07-01"`

  - `"thinking-binding-controls-2026-08-01"`

  - `"mid-conversation-system-clear-at-2026-08-21"`

  - `"compact-2026-09-04"`

  - `"inline-tools-2026-09-15"`

  - `"mcp-client-2026-09-15"`

  - `"ce-plugins-2026-09-01"`

  - `"spend-limit-reads-2026-09-26"`

  - `"telemetry-destinations-2026-08-11"`

  - `"webhooks-2026-10-07"`

  - `"admin-user-sign-out-2026-10-08"`

  - `"message-threads-2026-08-12"`

  - `"analytics-usage-cost-2026-08-24"`

  - `"experimental-claude-tag-2026-10-21"`

  - `"admin-ip-allowlist-2026-10-22"`

  - `"ce-claude-code-managed-settings-2026-10-06"`

  - `"ce-connectors-2026-09-16"`

  - `"ce-project-tags-2026-10-09"`

  - `"efs-2026-10-01"`

  - `"google-managed-data-controls-2026-09-01"`

  - `"mcp-client-2026-11-21"`

  - `"platform-efs-attestation-2026-11-05"`

  - `"resumption-2026-10-08"`

  - `"thinking-display-titles-2026-12-01"`

  - `"user-profiles-billing-2026-10-01"`
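Because every request must carry the beta header, it can help to set the headers in one place. A minimal sketch, assuming the version and authorization headers from the usage examples apply here too; `analytics_get` is an illustrative name, not part of any SDK.

```bash
# Hypothetical wrapper: GET an analytics endpoint with the required headers.
# Usage: analytics_get ENDPOINT [extra curl arguments...]
analytics_get() {
  endpoint=$1
  shift
  curl -sS -G "https://api.anthropic.com/v1/organizations/analytics/$endpoint" \
      -H 'anthropic-version: 2026-10-21' \
      -H 'anthropic-beta: analytics-usage-cost-2026-08-24' \
      -H "Authorization: Bearer $ANTHROPIC_API_KEY" \
      "$@"
}
```

For example, `analytics_get cost -d 'starting_at=2026-09-01T00:00:00Z'` requests a single row that aggregates the default range.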

#### Returns

- `data: array of BetaAnalyticsCostItem`

  Rows for this page, in the order set by `order_by` and `order`: one per combination of the `group_by[]` dimensions (and per time bucket, when `time_bucket_width` is set) with usage or cost in the range, or a single row when neither is set. Rows split out by `cost_type` or `token_type` (cost endpoint only) stay adjacent and are ranked as one unit.

  - `cost: BetaAnalyticsCostMetrics`

    Cost for this row.

    - `amount: string`

      Amount (post-discount, pre-credit) in fractional cents (minor units).

    - `currency: string`

      Currency code for the cost amount. Currently always `"USD"`.

      default: USD

    - `list_amount: string`

      List-price amount (pre-discount) in fractional cents.

    - `requests: number or null`

      Number of API requests in this row's scope. Null when `group_by[]` includes `cost_type` or `token_type`, because the count has no per-component attribution; read it from the ungrouped response instead. For sandbox (code-execution) events, this counts execution spans rather than HTTP requests; these rows have `product: null`.

  - `ending_at: string`

    End of the period this row covers (exclusive), as an RFC 3339 UTC timestamp: the end of the row's time bucket when a time-bucket width is set; otherwise the requested `ending_at` (or, when omitted, the earlier of now and `starting_at` plus 31 days) rounded down to the hour, because without a time bucket the report covers whole hours.

    format: date-time

  - `group: BetaAnalyticsCostGroup`

    The dimension values this row's cost is broken out by.

    - `actor: BetaAnalyticsActor or null`

      The identity the usage is attributed to: the user if one is attributed, else the service account, else the federated (cloud-platform) identity, else the API key. Populated only when `actor` is in `group_by[]`; null for usage with no attributable identity, and for users' and federated identities' usage when the reader is a member who can see only some workspaces. Distinct identities the server cannot render also read null, each as its own row.

      - `BetaAnalyticsReportUserActor object`

        - `type: "user_actor"`

          Actor type. Always `"user_actor"`.

        - `deleted: boolean`

          True when the account has been deleted, or when the user is no longer a member of the organization or its associated organizations (for example, their membership was removed or they were deprovisioned via your identity provider). `email_address` and `name` follow the rules described on those fields. The `user_id` is still populated for reconciliation.

        - `email_address: string or null`

          The user's current email address, including for most users who are no longer members of the organization. Null when the account has been deleted and for system-minted service accounts. Can also be withheld (null) for a user who is no longer a member.

        - `name: string or null`

          The user's current full name. `"Deleted User"` when the account has been deleted, or when the user is no longer a member and the organization hides removed users' names. Otherwise null when the user has not set one, or when `email_address` is withheld.

        - `user_id: string`

          Tagged user ID.

      - `BetaAnalyticsServiceAccountActor object`

        - `type: "service_account_actor"`

        - `service_account_id: string`

          Tagged service account ID.

      - `BetaAnalyticsFederatedActor object`

        - `type: "federated_actor"`

        - `provider: BetaAnalyticsFederatedActorProvider`

          The trusted provider that asserted the caller's identity.

          - `BetaAnalyticsFederatedActorAWSProvider object`

            - `type: "aws"`

            - `account_id: string`

              The AWS account the organization is bound to.

            - `signed_principal: string`

              The AWS-signed ARN of the IAM principal that made the requests.

          - `BetaAnalyticsFederatedActorAzureProvider object`

            - `type: "azure"`

            - `subscription_id: string`

              The Azure subscription the organization is bound to.

          - `BetaAnalyticsFederatedActorGCPProvider object`

            - `type: "gcp"`

            - `project_number: string`

              The Google Cloud project the organization is bound to.

          - `BetaAnalyticsFederatedActorOIDCProvider object`

            - `type: "oidc"`

            - `issuer: string or null`

              The federation issuer's URL.

        - `subject: string or null`

          The provider's identifier for the caller: on `aws`, the IAM principal ARN (one role is one actor across its sessions); on `gcp`, the caller's IAM principal identifier as Google Cloud reports it, such as `serviceAccount:<email>`, `user:<email>`, or a `principal://...` URI.

      - `BetaAnalyticsAPIActor object`

        - `type: "api_actor"`

        - `api_key_id: string`

          Tagged API key ID.

    - `actor_type: BetaAnalyticsActorType or null`

      Kind of identity the usage is attributed to; matches `actor.type` when `actor` is set. Populated only when `actor_type` is in `group_by[]`.

      - `"api_actor"`

      - `"federated_actor"`

      - `"service_account_actor"`

      - `"user_actor"`

    - `agent_id: string or null`

      Claude Managed Agents agent whose session incurred the usage. Populated only when `agent_id` is in `group_by[]`; null for usage outside a managed session.

    - `api_key_id: string or null`

      API key that authenticated the requests, as a tagged API key ID, regardless of which identity `actor` resolves to. Populated only when `api_key_id` is in `group_by[]`; null for usage not authenticated by an API key.

    - `claude_project_id: string or null`

      claude.ai Project the usage ran in, as its Project ID (for example `claude_proj_...` or `chan_...`), never the Project name. Claude Enterprise organizations only: where the organization can't use this dimension, a request that groups or filters by it returns HTTP 400. Null unless `claude_project_id` is in `group_by[]`; also null for usage outside a Project, for products that do not record a Project, for most usage from before Project IDs were captured, and for some usage that had no Project assigned when it ran.

      Grouping by `claude_project_id` cannot be combined with `group_by[]=rbac_group_id` or the `rbac_group_ids[]` filter.

      When grouping only by `claude_project_id`, only by Project tags, or by both (on `/cost`, `cost_type` and `token_type` don't count as other dimensions), the date range may span at most 3 days with `time_bucket_width` set to `1h` and at most 6 hours with `1m`. A parent organization's API key can group by `claude_project_id` only with daily buckets or no buckets, and can't group by a Project tag.

      Grouping by `claude_project_id` or a Project tag together with any other dimension requires daily buckets or no buckets, an `ending_at`, and a date range of at most 3 days. A parent organization's API key can't group that way.

    - `claude_tag_category: BetaAnalyticsClaudeTagCategory or null`

      Claude Tag (Claude in Slack) spend category: `engaged` (a person addressed Claude in a channel or thread), `proactive` (Claude responded without being addressed), `scheduled` (a scheduled routine ran), `monitoring` (Claude watched a channel it was asked to monitor), or `dm` (direct messages with Claude). Populated only when `claude_tag_category` is in `group_by[]`; null for usage that is not Claude Tag. New categories may be added over time.

      - `"dm"`

      - `"engaged"`

      - `"monitoring"`

      - `"proactive"`

      - `"scheduled"`

    - `claude_tag_user_id: string or null`

      Slack user ID (for example `U0123ABCDEF`), not a claude.ai user ID, of the member the Claude Tag (Claude in Slack) usage is attributed to. Populated only when `claude_tag_user_id` is in `group_by[]`; null for usage that is not Claude Tag and for Claude Tag usage that is not attributed to a single user (for example, `monitoring` usage and `proactive` usage that Claude initiated), so per-user rows can sum to less than the Claude Tag total. Cannot be combined with `group_by[]=rbac_group_id` or the `rbac_group_ids[]` filter.

    - `context_window: BetaAnalyticsContextWindow or null`

      Context-window pricing tier of the usage or cost. Null unless `context_window` is in `group_by[]`; it can also be null on grouped rows with no context-window tier, such as code execution.

      - `"0-200k"`

      - `"200k-1M"`

    - `cost_type: BetaAnalyticsGroupedCostType or null`

      Cost component this row covers; null when the row is the combined total.

      - `"code_execution"`

      - `"session_usage"`

      - `"tokens"`

      - `"web_search"`

    - `deployment_id: string or null`

      Deployment that started the Claude Managed Agents session. Populated only when `deployment_id` is in `group_by[]`; null for usage outside a managed session and for sessions that were not started by a deployment.

    - `environment_id: string or null`

      Claude Managed Agents environment the session ran in. Populated only when `environment_id` is in `group_by[]`; null for usage outside a managed session.

    - `inference_geo: BetaAnalyticsUsageCostInferenceGeo or null`

      Inference region of the usage or cost. Null unless `inference_geo` is in `group_by[]`; it can also be null on grouped rows where the region is not set (the rows that `inference_geos[]=not_available` matches).

      - `"global"`

      - `"us"`

    - `model: string or null`

      Model that produced the usage or cost, as a model name in the form the `models[]` filter accepts (for example, `claude-opus-5-5`). Null unless `model` is in `group_by[]`; it can also be null on grouped rows whose usage or cost is not attributed to a specific model, such as code execution or some flat fees.

    - `organization_id: string or null`

      UUID of the child organization the usage belongs to, on a parent organization's report across its children. Null unless `organization_id` is in `group_by[]`.

    - `product: string or null`

      Product surface that produced the usage or cost. Null unless product is in `group_by[]`; it can also be null on grouped rows whose usage cannot be attributed to a known surface. Values include `chat`, `claude_code`, `cowork`, `office_agent`, `claude_in_chrome`, `claude_design`, `claude_tag`, `chat_cowork_unified`, `claude_meetings`, and `science`. `claude_tag` is Claude Tag, the Claude product in Slack. `chat_cowork_unified` is Chat and Cowork unified, Cowork's features inside claude.ai chat: chat and Cowork usage by a member who has it turned on is reported under this value instead of `chat` or `cowork`. It is accepted as a filter only where Chat and Cowork unified is available. `claude_meetings` is work that Claude Meetings runs for the organization rather than for a user account. Some of that work is reported under `claude_code` instead, including work from before the organization's reports began to show `claude_meetings`. Other Claude Meetings usage, such as Claude using a member's connectors in a meeting, is reported as a member's own usage and not under `claude_meetings`. `science` is Claude Science. Use of the Claude Science plugin in chat and Cowork can be reported under `chat`, `cowork`, or `chat_cowork_unified` instead. `cc_security_autopatch` is work that Claude Security runs for the organization. Some unattributed usage is reported as "other".

    - `rbac_group_id: string or null`

      RBAC group (team) the usage is attributed to, as a public tagged `rbac_group_...` ID. The activity resources use the same form for this key, so a team has one ID across resources and the value round-trips as an `rbac_group_ids[]` filter value. Populated only when `rbac_group_id` is in `group_by[]`.

      Attribution uses any-membership semantics: a user in several groups contributes their full usage to each of those groups' rows, so the named-group rows overlap and their sum can exceed the organization total. A null value marks the single unassigned row: users in no group on that (UTC) day. For the true organization total, run the same query without `group_by[]`.

    - `service_tier: BetaAnalyticsServiceTier or null`

      Service tier the usage was served at. Populated only when `service_tier` is in `group_by[]`; null for usage with no service tier (for example, code execution).

      - `"batch"`

      - `"flex"`

      - `"flex_discount"`

      - `"priority"`

      - `"priority_on_demand"`

      - `"standard"`

    - `session_id: string or null`

      Claude Managed Agents session that incurred the usage. Populated only when `session_id` is in `group_by[]`; null for usage outside a managed session.

    - `slack_channel_id: string or null`

      Slack channel the usage originated from. Populated only when `slack_channel_id` is in `group_by[]`; null for usage outside Slack, for some Claude Tag usage that has no channel recorded, and for usage recorded before channel attribution was enabled.

    - `speed: BetaAnalyticsSpeed or null`

      Inference speed mode of the usage or cost: `fast` or `standard`. Null unless `speed` is in `group_by[]`.

      - `"fast"`

      - `"standard"`

    - `tags: map[map[string]] or null`

      The row's value for each tag in `group_by[]`, under its namespace, as in `{"claude_project": {"cost_code": "CC4410"}}`. A value is null for usage with no value for that key. Keys match ignoring case, so a row's key can differ in case from the key you sent. Under `claude_apps`, a value that isn't one of the key's values shows as `anthropic:unknown:<id>`, where `<id>` is the value's ID, or as `anthropic:unknown` if it has no ID. You can filter on these labels. Null unless a tag is in `group_by[]`.

    - `token_type: BetaAnalyticsTokenType or null`

      Token type when `cost_type` is `tokens`; null otherwise.

      - `"cache_creation.ephemeral_1h_input_tokens"`

      - `"cache_creation.ephemeral_5m_input_tokens"`

      - `"cache_read_input_tokens"`

      - `"output_tokens"`

      - `"uncached_input_tokens"`

    - `user_profile_id: string or null`

      User profile the usage was attributed to, as a tagged `uprof_` ID. Populated only when `user_profile_id` is in `group_by[]`; null for usage that named no profile.

    - `workspace_id: string or null`

      Workspace the usage occurred in, as a tagged workspace ID, including a Claude Platform organization's default workspace. Populated only when `workspace_id` is in `group_by[]`; null for usage in a Claude Enterprise organization's default workspace, which is its only workspace.

  - `starting_at: string`

    Start of the period this row covers (inclusive), as an RFC 3339 UTC timestamp: the start of the row's time bucket when a time-bucket width is set, otherwise the requested `starting_at` rounded down to the hour.

    format: date-time

- `data_refreshed_at: string or null`

  RFC 3339 timestamp of the export this response was served from. Null when no export yet covers any part of the requested range, in which case `data` is empty. Data beyond this watermark is incomplete; for stable results, set `ending_at` to this value or earlier. Data is typically refreshed every 4 hours. Values can be revised as late events arrive and reconciliation runs, until about 7 days after the end of the calendar month the usage falls in; for example, values for October 1 can change until about November 7.

  format: date-time

- `has_more: boolean`

  Whether another page is available. When true, pass `next_page` as the `page` parameter to fetch it.

- `next_page: string or null`

  Opaque cursor for the next page, or null when `has_more` is false. Pass it as the `page` parameter, keeping the other parameters unchanged. A cursor can expire after the underlying data refreshes; the request then returns HTTP 410 and pagination must restart from the first page.
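
The `has_more`, `next_page`, and HTTP 410 rules above can be sketched as a pagination loop. This is a minimal example, assuming a hypothetical `fetch` callable that sends the request and returns the HTTP status and parsed JSON body; the `collect_rows` name and the `max_restarts` limit are illustrative, not part of the API.

```python
from typing import Callable


def collect_rows(
    fetch: Callable[[dict], tuple],  # hypothetical: params -> (status, JSON body)
    params: dict,
    max_restarts: int = 3,  # assumed limit, chosen for illustration
) -> list:
    """Return every row in `data`, restarting if the cursor expires."""
    for _ in range(max_restarts + 1):
        rows = []  # start empty so rows from an expired pass are discarded
        query = dict(params)
        while True:
            status, body = fetch(query)
            if status == 410:
                break  # cursor expired: restart from the first page
            if status != 200:
                raise RuntimeError(f"unexpected HTTP status {status}")
            rows.extend(body["data"])
            if not body["has_more"]:
                return rows
            # Keep the other parameters unchanged; only `page` varies.
            query = {**params, "page": body["next_page"]}
    raise RuntimeError("cursor kept expiring; giving up")
```

Discarding the partial result on restart avoids mixing rows served before and after a data refresh.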

#### Errors

Any method can also return the general [HTTP errors](https://platform.claude.com/docs/en/api/errors?sdk=http).

Each code below is the value of `error.details.error_code` in the response body.

- `cmek_key_disabled` (HTTP status 400)

  The workspace's customer-managed encryption key is disabled or revoked. Re-enable the key, then retry.
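
A minimal sketch of reading the code from an error body follows. The helper names are hypothetical, and it assumes that general HTTP errors may omit `error.details`, so each level is read defensively.

```python
from typing import Optional


def error_code(body: dict) -> Optional[str]:
    """Hypothetical helper: return `error.details.error_code`, or None if absent."""
    error = body.get("error") or {}
    details = error.get("details") or {}  # assumed to be missing on some errors
    return details.get("error_code")


def needs_key_reenabled(status: int, body: dict) -> bool:
    """True when the customer-managed key must be re-enabled before retrying."""
    return status == 400 and error_code(body) == "cmek_key_disabled"
```

Retrying this error automatically is unlikely to help until someone re-enables the key.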

#### Example

```bash
curl -G https://api.anthropic.com/v1/organizations/analytics/cost \
    -H 'anthropic-version: 2026-10-21' \
    -H 'anthropic-beta: analytics-usage-cost-2026-08-24' \
    -H "Authorization: Bearer $ANTHROPIC_API_KEY" \
    -d 'starting_at=2026-09-01T00:00:00Z'
```

##### Response (200)

```json
{
  "data": [
    {
      "cost": {
        "amount": "41280.000000",
        "currency": "USD",
        "list_amount": "51600.000000",
        "requests": 128
      },
      "ending_at": "2026-10-01T00:00:00Z",
      "group": {
        "actor": {
          "deleted": false,
          "email_address": "user@example.com",
          "name": "Jane Doe",
          "type": "user_actor",
          "user_id": "user_01WxYzAbCdEfGhJkMnPqRsTu"
        },
        "actor_type": "user_actor",
        "agent_id": "agent_01VHd3EAGJ6PLkP9LM7DDu3f",
        "api_key_id": "apikey_01BcDeFgHjKmNpQrStUvWxYz",
        "claude_project_id": "claude_proj_01Nm7PqRsTuVwXyZaBcDeFgH",
        "claude_tag_category": "dm",
        "claude_tag_user_id": "U0123ABCDEF",
        "context_window": "0-200k",
        "cost_type": "tokens",
        "deployment_id": "depl_01JFC6ihzZHtAuyHsaENdJhY",
        "environment_id": "env_017oTjuGedHtjhJauVC5xGJD",
        "inference_geo": "global",
        "model": "claude-opus-5-5",
        "organization_id": "12345678-1234-5678-1234-567812345678",
        "product": "chat",
        "rbac_group_id": "rbac_group_012rppKaSVsmTo6NqRDXQXNF",
        "service_tier": "standard",
        "session_id": "sesn_0187kPDyNCwibNNvfaPEApCJ",
        "slack_channel_id": "C0123ABCDEF",
        "speed": "fast",
        "tags": {
          "foo": {
            "foo": "string"
          }
        },
        "token_type": "cache_creation.ephemeral_1h_input_tokens",
        "user_profile_id": "uprof_01M33NeYUQK2WV9PpYcsPHLi",
        "workspace_id": "wrkspc_01AbCdEfGhJkLmNpQrStUvWx"
      },
      "starting_at": "2026-09-01T00:00:00Z"
    }
  ],
  "data_refreshed_at": "2026-10-01T04:02:11Z",
  "has_more": true,
  "next_page": "next_page"
}
```
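
Because `actor` is a union keyed on `type` and `amount` is a decimal string, a client might total cost per actor as sketched below. The function names are hypothetical, and the sketch assumes all rows share one `currency` and do not overlap (for example, the query is not grouped by `rbac_group_id`).

```python
from collections import defaultdict
from decimal import Decimal
from typing import Optional

# Field that identifies each actor variant listed in the response schema.
ID_FIELDS = {
    "user_actor": "user_id",  # populated even for deleted users
    "service_account_actor": "service_account_id",
    "federated_actor": "subject",  # may be null
    "api_actor": "api_key_id",
}


def actor_key(actor: Optional[dict]) -> tuple:
    """Hypothetical helper: a (type, id) key for one actor."""
    if actor is None:
        return (None, None)
    id_field = ID_FIELDS.get(actor["type"])
    return (actor["type"], actor.get(id_field) if id_field else None)


def cost_by_actor(rows: list) -> dict:
    """Sum `cost.amount` per actor. Assumes one currency and non-overlapping rows."""
    totals = defaultdict(Decimal)
    for row in rows:
        # Decimal keeps the string amount exact, unlike float.
        totals[actor_key(row["group"]["actor"])] += Decimal(row["cost"]["amount"])
    return dict(totals)
```

Keying users on `user_id` rather than `name` keeps separate accounts apart even when several are reported as `"Deleted User"`.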

#### Example (Claude Platform on AWS)

```bash
curl -G "https://aws-external-anthropic.$AWS_REGION.api.aws/v1/organizations/analytics/cost" \
    -H 'anthropic-version: 2026-10-21' \
    -H 'anthropic-beta: analytics-usage-cost-2026-08-24' \
    --aws-sigv4 "aws:amz:$AWS_REGION:aws-external-anthropic" \
    --user "$AWS_ACCESS_KEY_ID:$AWS_SECRET_ACCESS_KEY" \
    -H "x-amz-security-token: $AWS_SESSION_TOKEN" \
    -H "anthropic-workspace-id: $ANTHROPIC_AWS_WORKSPACE_ID" \
    -d 'starting_at=2026-09-01T00:00:00Z'
```

#### Example (Google Cloud, Anthropic managed)

```bash
curl -G "https://claude.googleapis.com/v1/projects/$ANTHROPIC_GOOGLE_CLOUD_PROJECT/locations/global/claudeOrganization/invoke/v1/organizations/analytics/cost" \
    -H 'anthropic-version: 2026-10-21' \
    -H 'anthropic-beta: analytics-usage-cost-2026-08-24' \
    -H "Authorization: Bearer $(gcloud auth application-default print-access-token)" \
    -d 'starting_at=2026-09-01T00:00:00Z'
```
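
The grouping rules described on the `claude_project_id` field combine several conditions, so a client-side pre-check can make them easier to follow. This is a sketch for `/cost` only: the function and its parameters are hypothetical, and it does not model Project tags. The server's response remains authoritative.

```python
from datetime import timedelta
from typing import Optional

# Range caps when grouping only by claude_project_id.
SPAN_CAPS = {"1h": timedelta(days=3), "1m": timedelta(hours=6)}


def project_grouping_problem(
    group_by: list,
    bucket: Optional[str],  # time_bucket_width: "1d", "1h", "1m", or None
    span: Optional[timedelta],  # None when ending_at is omitted
    parent_key: bool = False,
    rbac_filter: bool = False,
) -> Optional[str]:
    """Hypothetical check: return a reason the request may be rejected, or None."""
    dims = set(group_by)
    if "claude_project_id" not in dims:
        return None
    if "rbac_group_id" in dims or rbac_filter:
        return "cannot combine with RBAC grouping or filter"
    daily_or_none = bucket in (None, "1d")
    # On /cost, cost_type and token_type don't count as other dimensions.
    others = dims - {"claude_project_id", "cost_type", "token_type"}
    if others:
        if parent_key:
            return "parent organization key cannot add other dimensions"
        if not daily_or_none:
            return "needs daily buckets or none"
        if span is None or span > timedelta(days=3):
            return "needs ending_at and a range of at most 3 days"
        return None
    if parent_key and not daily_or_none:
        return "parent organization key needs daily buckets or none"
    # ending_at is required when time_bucket_width is set.
    if bucket is not None and span is None:
        return "needs ending_at when time_bucket_width is set"
    cap = SPAN_CAPS.get(bucket)
    if cap is not None and span > cap:
        return f"range too long for {bucket} buckets"
    return None
```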

## Analytics › Usage Report

### Get Token Usage Over Time

**GET** `/v1/organizations/analytics/usage_report`

[Legacy] Get token usage over time across a date range.

Returns token usage bucketed by minute, hour, or day, optionally broken down by one or more `group_by[]` dimensions, such as product or model. Available to organizations on a Claude Enterprise plan. Requires an API key with the `read:analytics` scope.

This endpoint is one of the legacy Claude Enterprise usage and cost reports. For new integrations, use [`GET /v1/organizations/analytics/usage`](https://platform.claude.com/docs/en/api/beta/organization/analytics/usage/list?sdk=http) in the Usage and Cost Analytics API instead. To move an existing integration, see [Migrate from the Claude Enterprise usage and cost reports](https://platform.claude.com/docs/en/manage-claude/usage-cost-analytics-api?sdk=http#migrate-from-enterprise-analytics-reports).

#### Query parameters

- `starting_at: string`

  Start of range, inclusive, as an RFC 3339 timestamp that includes a time zone. Must be no earlier than 2026-01-01T00:00:00Z and, on the first page, on a UTC day no more than 456 days before the current UTC day.

  format: date-time

- `bucket_width: optional "1d" or "1h" or "1m"`

  Time bucket granularity.

  default: 1d

  - `"1d"`

  - `"1h"`

  - `"1m"`

- `"claude_tag_categories[]": optional array of BetaAnalyticsClaudeTagCategory`

  Filter to Claude Tag (Claude in Slack) usage in specific spend categories. Usage with no category never matches. Use `group_by[]=claude_tag_category` to break out per-category values.

  maxItems: 100

  - `"dm"`

  - `"engaged"`

  - `"monitoring"`

  - `"proactive"`

  - `"scheduled"`

- `"claude_tag_user_ids[]": optional array of string`

  Filter to Claude Tag (Claude in Slack) usage attributed to specific Slack users, by Slack user ID (for example `U0123ABCDEF`), not claude.ai user ID. Usage that is not Claude Tag, and Claude Tag usage not attributed to a single user, never matches. Use `group_by[]=claude_tag_user_id` to break out per-user values.

  maxItems: 100

- `"context_windows[]": optional array of BetaAnalyticsContextWindow`

  Filter to specific context-window pricing tiers. Use `group_by[]=context_window` to break out per-tier values.

  maxItems: 100

  - `"0-200k"`

  - `"200k-1M"`

- `ending_at: optional string`

  End of range, exclusive. When omitted, defaults to the earlier of now and `starting_at` + 31 days. The range may span at most 31 days. A `starting_at` or `ending_at` in the last second of a minute, such as 23:59:59, counts as the start of the next minute.

  format: date-time

- `"group_by[]": optional array of "claude_tag_category" or "claude_tag_user_id" or "context_window" or 6 more`

  Dimensions to break each time bucket out by. Defaults to no grouping (one total per bucket). Each bucket reports at most its top 100 groups; a group beyond that cap has no row in that bucket (there is no remainder row), so grouped buckets are not exhaustive when a dimension has more than 100 distinct values.

  maxItems: 100

  - `"claude_tag_category"`

  - `"claude_tag_user_id"`

  - `"context_window"`

  - `"inference_geo"`

  - `"model"`

  - `"product"`

  - `"rbac_group_id"`

  - `"slack_channel_id"`

  - `"speed"`

- `"inference_geos[]": optional array of BetaAnalyticsInferenceGeoFilter`

  Filter to specific inference regions. `not_available` matches rows where the region is unset. Use `group_by[]=inference_geo` to break out per-region values.

  maxItems: 100

  - `"global"`

  - `"not_available"`

  - `"us"`

- `limit: optional number`

  Maximum number of time buckets per page. Defaults and caps vary by `bucket_width` (`1d`: default 7, max 31; `1h`: default 24, max 168; `1m`: default 60, max 256).

  minimum: 1

- `"models[]": optional array of string`

  Models to include. Defaults to all models. Use `group_by[]=model` to break out per-model values.

  maxItems: 100

- `page: optional string`

  Opaque cursor from a previous response's `next_page` field.

- `"products[]": optional array of BetaAnalyticsProductFilter`

  Product surfaces to include. Defaults to all products. Use `group_by[]=product` to break out per-product values.

  maxItems: 100

  - `"chat"`

  - `"chat_cowork_unified"`

  - `"claude-tag"`

  - `"claude_code"`

  - `"claude_design"`

  - `"claude_in_chrome"`

  - `"claude_meetings"`

  - `"cowork"`

  - `"office_agent"`

  - `"science"`

- `"rbac_group_ids[]": optional array of string`

  Filter to usage attributed to specific RBAC groups. Accepts tagged RBAC group IDs (`rbac_group_...`) or bare group UUIDs. A row matches when the user belonged to any of the listed groups on the (UTC) day the usage occurred; usage with no group attribution never matches.

  maxItems: 100

- `"slack_channel_ids[]": optional array of string`

  Filter to usage originating from specific Slack channels. Use `group_by[]=slack_channel_id` to break out per-channel values.

  maxItems: 100

- `"speeds[]": optional array of "fast" or "standard"`

  Filter to fast or standard inference mode. Use `group_by[]=speed` to break out per-mode values.

  maxItems: 100

  - `"fast"`

  - `"standard"`

- `"user_ids[]": optional array of string`

  Filter to specific users by tagged user ID.

  maxItems: 100
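
Since a request may span at most 31 days and `limit` is capped per `bucket_width`, a longer report has to be split into windows and pages. The sketch below shows one way to do that; the helper names are hypothetical, and the page count assumes each window starts on a bucket boundary.

```python
import math
from datetime import datetime, timedelta, timezone

MAX_SPAN = timedelta(days=31)
# bucket_width -> (bucket length, maximum `limit`)
BUCKETS = {
    "1d": (timedelta(days=1), 31),
    "1h": (timedelta(hours=1), 168),
    "1m": (timedelta(minutes=1), 256),
}


def windows(start: datetime, end: datetime):
    """Yield (starting_at, ending_at) pairs that each span at most 31 days."""
    while start < end:
        stop = min(start + MAX_SPAN, end)
        yield start, stop
        start = stop  # ending_at is exclusive, so windows do not overlap


def min_pages(span: timedelta, bucket_width: str) -> int:
    """Pages needed at the maximum `limit`; assumes a bucket-aligned start."""
    width, cap = BUCKETS[bucket_width]
    return math.ceil(math.ceil(span / width) / cap)


start = datetime(2026, 9, 1, tzinfo=timezone.utc)
end = datetime(2026, 11, 1, tzinfo=timezone.utc)
plan = [(a, b, min_pages(b - a, "1h")) for a, b in windows(start, end)]
```

A full 31-day window at `1h` holds 744 buckets, which takes five pages at the cap of 168.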

#### Headers

- `"anthropic-version": optional string`

  The version of the Claude API you want to use.

  Read more about [versioning and the version history](https://platform.claude.com/docs/en/api/versioning?sdk=http).
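
The query parameters and header above can be combined into a request as sketched here. It assumes that array parameters such as `group_by[]` are sent as repeated keys and that percent-encoded brackets are accepted; `build_request` is a hypothetical helper, and the URL and header values come from this endpoint's curl example. The sketch builds the request without sending it.

```python
from urllib.parse import urlencode
from urllib.request import Request

URL = "https://api.anthropic.com/v1/organizations/analytics/usage_report"


def build_request(api_key: str, params: dict) -> Request:
    """Hypothetical helper: build a GET request for the usage report."""
    # doseq=True repeats the key once per list item (assumed array encoding).
    query = urlencode(params, doseq=True)
    headers = {
        "anthropic-version": "2026-10-21",
        "Authorization": f"Bearer {api_key}",
    }
    return Request(f"{URL}?{query}", headers=headers, method="GET")


request = build_request(
    "placeholder-key",  # illustrative; read a real key from the environment
    {"starting_at": "2026-09-01T00:00:00Z", "group_by[]": ["product", "model"], "limit": 31},
)
```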

#### Returns

- `data: array of BetaAnalyticsUsageReportTimeBucket`

  Time buckets for this page, oldest first: one per `bucket_width` interval, including intervals with no data (their `results` list is empty). A page holds at most `limit` buckets.

  - `ending_at: string`

    End of the time bucket (exclusive) in RFC 3339 format.

    format: date-time

  - `results: array of BetaAnalyticsUsageBucketedResult`

    Rows for this time bucket. Empty when the bucket has no data; otherwise a single combined row when `group_by[]` is omitted, or one row per group (subject to the per-bucket group cap described on the `group_by[]` parameter).

    - `cache_creation: BetaCacheCreation`

      The number of input tokens used for cache creation, split by cache entry lifetime.

      - `ephemeral_1h_input_tokens: number`

        The number of input tokens used to create the 1-hour cache entry.

        default: 0, minimum: 0

      - `ephemeral_5m_input_tokens: number`

        The number of input tokens used to create the 5-minute cache entry.

        default: 0, minimum: 0

    - `cache_read_input_tokens: number`

      The number of input tokens read from the cache.

    - `claude_tag_category: BetaAnalyticsClaudeTagCategory or null`

      Claude Tag (Claude in Slack) spend category: `engaged` (a person addressed Claude in a channel or thread), `proactive` (Claude responded without being addressed), `scheduled` (a scheduled routine ran), `monitoring` (Claude watched a channel it was asked to monitor), or `dm` (direct messages with Claude). Populated only when `claude_tag_category` is in `group_by[]`; null for usage that is not Claude Tag. New categories may be added over time.

      - `"dm"`

      - `"engaged"`

      - `"monitoring"`

      - `"proactive"`

      - `"scheduled"`

    - `claude_tag_user_id: string or null`

      Slack user ID (for example `U0123ABCDEF`), not a claude.ai user ID, of the member the Claude Tag (Claude in Slack) usage is attributed to. Populated only when `claude_tag_user_id` is in `group_by[]`; null for usage that is not Claude Tag and for Claude Tag usage that is not attributed to a single user (for example, `monitoring` usage and `proactive` usage that Claude initiated), so per-user rows can sum to less than the Claude Tag total. Cannot be combined with `group_by[]=rbac_group_id` or the `rbac_group_ids[]` filter.

    - `context_window: BetaAnalyticsContextWindow or null`

      Context-window pricing tier of the usage or cost. Null unless `context_window` is in `group_by[]`; it can also be null on grouped rows with no context-window tier, such as code execution.

      - `"0-200k"`

      - `"200k-1M"`

    - `inference_geo: "global" or "us" or null`

      Inference region of the usage or cost. Null unless `inference_geo` is in `group_by[]`; it can also be null on grouped rows where the region is not set (the rows that `inference_geos[]=not_available` matches).

      - `"global"`

      - `"us"`

    - `model: string or null`

      Model that produced the usage or cost, as a model name in the form the `models[]` filter accepts (for example, `claude-opus-5-5`). Null unless `model` is in `group_by[]`; it can also be null on grouped rows whose usage or cost is not attributed to a specific model, such as code execution or some flat fees.

    - `output_tokens: number`

      The number of output tokens generated.

    - `product: string or null`

      Product surface that produced the usage or cost. Null unless `product` is in `group_by[]`; it can also be null on grouped rows whose usage cannot be attributed to a known surface. Values include `chat`, `claude_code`, `cowork`, `office_agent`, `claude_in_chrome`, `claude_design`, `claude-tag`, `chat_cowork_unified`, `claude_meetings`, and `science`. Some unattributed usage is reported as `other`.

      `claude-tag` is Claude Tag, the Claude product in Slack.

      `chat_cowork_unified` is Chat and Cowork unified (Cowork's features inside claude.ai chat). Chat and Cowork usage by a member who has it turned on is reported under this value instead of `chat` or `cowork`. It is accepted as a filter only where Chat and Cowork unified is available.

      `claude_meetings` is work that Claude Meetings runs for the organization rather than for a user account. Some of that work is reported under `claude_code` instead, including work from before the organization's reports began to show `claude_meetings`. Other Claude Meetings usage, such as Claude using a member's connectors in a meeting, is reported as that member's own usage and not under `claude_meetings`.

      `science` is Claude Science. Use of the Claude Science plugin in chat and Cowork can be reported under `chat`, `cowork`, or `chat_cowork_unified` instead.

      `cc_security_autopatch` is work that Claude Security runs for the organization.

    - `rbac_group_id: string or null`

      RBAC group (team) the usage is attributed to, as a public tagged `rbac_group_...` ID. The activity resources use the same form for this key, so a team has one ID across resources and the value round-trips as an `rbac_group_ids[]` filter value. Populated only when `rbac_group_id` is in `group_by[]`.

      Attribution uses any-membership semantics: a user in several groups contributes their full usage to each of those groups' rows, so the named-group rows overlap and their sum can exceed the organization total. A null value marks the single unassigned row: users in no group on that (UTC) day. For the true organization total, run the same query without `group_by[]`.

    - `requests: number or null`

      Number of API requests in this row's scope. For sandbox or code execution events, this counts execution spans rather than HTTP requests (these rows have `product: null`).

    - `server_tool_use: BetaAnalyticsServerToolUse`

      Server-side tool usage metrics.

      - `web_search_requests: number`

        The number of web search requests made.

    - `slack_channel_id: string or null`

      Slack channel the usage originated from. Populated only when `slack_channel_id` is in `group_by[]`; null for usage outside Slack, for some Claude Tag usage that has no channel recorded, and for usage recorded before channel attribution was enabled.

    - `speed: "fast" or "standard" or null`

      Inference speed mode of the usage or cost: `fast` or `standard`. Null unless `speed` is in `group_by[]`.

      - `"fast"`

      - `"standard"`

    - `uncached_input_tokens: number`

      The number of uncached input tokens processed.

  - `starting_at: string`

    Start of the time bucket (inclusive) in RFC 3339 format.

    format: date-time

- `data_refreshed_at: string or null`

  RFC 3339 timestamp of the newest data refresh this request reads, determined when the first page is served. Later pages return the same value unless the first page returned null. Null when no export yet covers any part of the requested range, in which case every bucket's `results` list is empty. Buckets beyond this watermark are incomplete; for stable results, set `ending_at` to this value or earlier. Data is typically refreshed every 4 hours. Values can be revised as late events arrive and reconciliation runs, until about 7 days after the end of the calendar month the usage falls in; for example, values for October 1 can change until about November 7.

  format: date-time

- `has_more: boolean`

  Whether another page is available. When true, pass `next_page` as the `page` parameter to fetch it.

- `next_page: string or null`

  Opaque cursor for the next page, or null when `has_more` is false. Pass it as the `page` parameter, keeping the other parameters unchanged. A cursor can expire after the underlying data refreshes; the request then returns HTTP 410 and pagination must restart from the first page.

- `organization_id: string`

  ID of the organization.
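
The any-membership semantics of `rbac_group_id` are easiest to see with numbers. This sketch models the attribution rule for a single day using made-up users, groups, and token counts; it illustrates the described behavior and is not the server's implementation.

```python
from collections import defaultdict


def rows_by_group(usage: dict, memberships: dict) -> dict:
    """Model any-membership attribution: each group gets a member's full usage."""
    rows = defaultdict(int)
    for user, tokens in usage.items():
        # Users in no group fall into the single unassigned (None) row.
        for group in memberships.get(user) or [None]:
            rows[group] += tokens
    return dict(rows)


# Hypothetical data, for illustration only.
usage = {"user_a": 100, "user_b": 50, "user_c": 25}
memberships = {"user_a": ["group_x", "group_y"], "user_b": ["group_x"]}

rows = rows_by_group(usage, memberships)
true_total = sum(usage.values())  # 175: the total without group_by[]
grouped_sum = sum(rows.values())  # 275: user_a is counted in two rows
```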

#### Example

```bash
curl -G https://api.anthropic.com/v1/organizations/analytics/usage_report \
    -H 'anthropic-version: 2026-10-21' \
    -H "Authorization: Bearer $ANTHROPIC_API_KEY" \
    -d 'starting_at=2026-09-01T00:00:00Z'
```

##### Response (200)

```json
{
  "data": [
    {
      "ending_at": "2019-12-27T18:11:19.117Z",
      "results": [
        {
          "cache_creation": {
            "ephemeral_1h_input_tokens": 0,
            "ephemeral_5m_input_tokens": 0
          },
          "cache_read_input_tokens": 0,
          "claude_tag_category": "dm",
          "claude_tag_user_id": "U0123ABCDEF",
          "context_window": "0-200k",
          "inference_geo": "global",
          "model": "claude-opus-5-5",
          "output_tokens": 0,
          "product": "chat",
          "rbac_group_id": "rbac_group_012rppKaSVsmTo6NqRDXQXNF",
          "requests": 0,
          "server_tool_use": {
            "web_search_requests": 10
          },
          "slack_channel_id": "C0123ABCDEF",
          "speed": "fast",
          "uncached_input_tokens": 0
        }
      ],
      "starting_at": "2019-12-27T18:11:19.117Z"
    }
  ],
  "data_refreshed_at": "2019-12-27T18:11:19.117Z",
  "has_more": true,
  "next_page": "next_page",
  "organization_id": "org_013FP9SaFPBg7Kw7fetjn6cF"
}
```
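
A client reading this response might count only buckets that end at or before `data_refreshed_at`, and estimate when a day's values stop being revised. The sketch below uses hypothetical helper names and assumes that the uncached, cache-read, and cache-creation counts do not overlap and that the rows are not grouped by `rbac_group_id`.

```python
from datetime import date, datetime, timedelta


def parse_ts(value: str) -> datetime:
    # Replace "Z" so older Python versions accept the timestamp.
    return datetime.fromisoformat(value.replace("Z", "+00:00"))


def complete_input_tokens(page: dict) -> int:
    """Sum input tokens in buckets that end at or before the watermark."""
    if page["data_refreshed_at"] is None:
        return 0  # no export covers the range, so every bucket is empty
    watermark = parse_ts(page["data_refreshed_at"])
    total = 0
    for bucket in page["data"]:
        if parse_ts(bucket["ending_at"]) > watermark:
            continue  # incomplete bucket
        for row in bucket["results"]:
            # Assumption: these four counts are disjoint.
            created = row["cache_creation"]
            total += (
                row["uncached_input_tokens"]
                + row["cache_read_input_tokens"]
                + created["ephemeral_1h_input_tokens"]
                + created["ephemeral_5m_input_tokens"]
            )
    return total


def settles_around(day: date) -> date:
    """Approximate date revisions end: 7 days after the month's last day."""
    first_of_next = date(day.year + day.month // 12, day.month % 12 + 1, 1)
    return first_of_next - timedelta(days=1) + timedelta(days=7)
```

For October 1, `settles_around` gives November 7, matching the example on the `data_refreshed_at` field.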

## Analytics › User Usage Report

### Get Per-User Token Usage

**GET** `/v1/organizations/analytics/user_usage_report`

[Legacy] Get per-user token usage across a date range.

Returns usage per user, ranked by the chosen token metric; `group_by[]` or `bucket_width` splits a user across several rows. Use this endpoint to see which users consume the most tokens. Available to organizations on a Claude Enterprise plan. Requires an API key with the `read:analytics` scope.

Only usage attributed to a user account is included, so usage with no user account, such as Code Review usage and Claude Tag usage in Slack channels, is left out. Claude Tag one-to-one direct messages are included, with product `claude-tag`, only for members who have connected a Claude account. To see all usage by product, call `GET /v1/organizations/analytics/usage_report` with `group_by[]=product`.

This endpoint is one of the legacy Claude Enterprise usage and cost reports. For new integrations, use [`GET /v1/organizations/analytics/usage`](https://platform.claude.com/docs/en/api/beta/organization/analytics/usage/list?sdk=http) in the Usage and Cost Analytics API instead. To move an existing integration, see [Migrate from the Claude Enterprise usage and cost reports](https://platform.claude.com/docs/en/manage-claude/usage-cost-analytics-api?sdk=http#migrate-from-enterprise-analytics-reports).
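
Because this report leaves out usage with no user account, comparing it with `usage_report` gives a rough estimate of that excluded share. A minimal sketch, assuming both reports cover the same hour-aligned range, are grouped by `product`, and have already been reduced to one token metric; the function name, input shapes, and numbers are hypothetical.

```python
from collections import Counter


def unattributed_by_product(org_totals: dict, user_rows: list) -> dict:
    """Estimate per-product tokens not attributed to any user account.

    org_totals: product -> tokens, summed from usage_report (assumed shape).
    user_rows: (product, tokens) pairs from user_usage_report (assumed shape).
    """
    attributed = Counter()
    for product, tokens in user_rows:
        attributed[product] += tokens
    # Counter returns 0 for products with no per-user rows.
    return {p: total - attributed[p] for p, total in org_totals.items()}


# Made-up numbers, for illustration only.
gap = unattributed_by_product(
    {"chat": 500, "claude-tag": 300},
    [("chat", 200), ("chat", 300), ("claude-tag", 40)],
)
```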

#### Query parameters

- `starting_at: string`

  Start of range, inclusive, as an RFC 3339 timestamp that includes a time zone. Must be no earlier than 2026-01-01T00:00:00Z and, on the first page, on a UTC day no more than 456 days before the current UTC day.

  format: date-time

- `bucket_width: optional "1d" or "1h" or "1m"`

  Time-bucket granularity. When set, each row's `starting_at` and `ending_at` are populated and one actor may span several rows (one per time bucket with usage). The time bucket counts toward `limit`, so one page can return multiple rows for the same actor. `ending_at` is required when `bucket_width` is set, and with `bucket_width="1m"` the range may span at most 24 hours. When omitted, each row aggregates the requested range with `starting_at` and `ending_at` each rounded down to the hour.

  - `"1d"`

  - `"1h"`

  - `"1m"`

- `"claude_tag_categories[]": optional array of BetaAnalyticsClaudeTagCategory`

  Filter to Claude Tag (Claude in Slack) usage in specific spend categories. Usage with no category never matches. Use `group_by[]=claude_tag_category` to break out per-category values.

  maxItems: 100

  - `"dm"`

  - `"engaged"`

  - `"monitoring"`

  - `"proactive"`

  - `"scheduled"`

- `"claude_tag_user_ids[]": optional array of string`

  Filter to Claude Tag (Claude in Slack) usage attributed to specific Slack users, by Slack user ID (for example `U0123ABCDEF`), not claude.ai user ID. Usage that is not Claude Tag, and Claude Tag usage not attributed to a single user, never matches. Use `group_by[]=claude_tag_user_id` to break out per-user values.

  maxItems: 100

- `"context_windows[]": optional array of BetaAnalyticsContextWindow`

  Filter to specific context-window pricing tiers. Use `group_by[]=context_window` to break out per-tier values.

  maxItems: 100

  - `"0-200k"`

  - `"200k-1M"`

- `ending_at: optional string`

  End of range, exclusive. When omitted, defaults to the earlier of now and `starting_at` + 31 days. The range may span at most 31 days. A `starting_at` or `ending_at` in the last second of a minute, such as 23:59:59, counts as the start of the next minute.

  format: date-time

- `exclude_deleted_users: optional boolean`

  If true, omit rows for users who are deleted (`deleted: true`). A page may contain fewer than `limit` rows; use `has_more` and `next_page` to paginate as usual.

  default: false

- `"group_by[]": optional array of "claude_tag_category" or "claude_tag_user_id" or "context_window" or 6 more`

  Break each actor's row out by the given dimensions. Accepts the same values as the bucketed `/usage_report` endpoint. `limit` bounds the number of (actor × time bucket × dimension) rows, so one actor may span several rows when dimensions or `bucket_width` are present.

  maxItems: 100

  - `"claude_tag_category"`

  - `"claude_tag_user_id"`

  - `"context_window"`

  - `"inference_geo"`

  - `"model"`

  - `"product"`

  - `"rbac_group_id"`

  - `"slack_channel_id"`

  - `"speed"`

- `"inference_geos[]": optional array of BetaAnalyticsInferenceGeoFilter`

  Filter to specific inference regions. `not_available` matches rows where the region is unset. Use `group_by[]=inference_geo` to break out per-region values.

  maxItems: 100

  - `"global"`

  - `"not_available"`

  - `"us"`

- `limit: optional number`

  Number of rows per page (1-1000, default 20). Each actor gets one row unless `group_by[]` or `bucket_width` splits the actor across rows. The exception is `cost_type`/`token_type` fan-out rows (cost endpoint only): they do not count toward this limit, so `data` can exceed it.

  default: 20, minimum: 1, maximum: 1000

- `"models[]": optional array of string`

  Models to include. Defaults to all models. Use `group_by[]=model` to break out per-model values.

  maxItems: 100

- `order: optional "asc" or "desc"`

  Sort direction. Defaults to `desc`.

  default: desc

  - `"asc"`

  - `"desc"`

- `order_by: optional "output_tokens" or "requests" or "total_tokens" or "uncached_input_tokens"`

  Metric to rank actors by. Defaults to `total_tokens`.

  default: total_tokens

  - `"output_tokens"`

  - `"requests"`

  - `"total_tokens"`

  - `"uncached_input_tokens"`

- `page: optional string`

  Opaque cursor from a previous response's `next_page` field.

- `"products[]": optional array of BetaAnalyticsProductFilter`

  Product surfaces to include. Defaults to all products. Use `group_by[]=product` to break out per-product values.

  maxItems: 100

  - `"chat"`

  - `"chat_cowork_unified"`

  - `"claude-tag"`

  - `"claude_code"`

  - `"claude_design"`

  - `"claude_in_chrome"`

  - `"claude_meetings"`

  - `"cowork"`

  - `"office_agent"`

  - `"science"`

- `"rbac_group_ids[]": optional array of string`

  Filter to usage attributed to specific RBAC groups. Accepts tagged RBAC group IDs (`rbac_group_...`) or bare group UUIDs. A row matches when the user belonged to any of the listed groups on the (UTC) day the usage occurred; usage with no group attribution never matches.

  maxItems: 100

- `"slack_channel_ids[]": optional array of string`

  Filter to usage originating from specific Slack channels. Use `group_by[]=slack_channel_id` to break out per-channel values.

  maxItems: 100

- `"speeds[]": optional array of "fast" or "standard"`

  Filter to fast or standard inference mode. Use `group_by[]=speed` to break out per-mode values.

  maxItems: 100

  - `"fast"`

  - `"standard"`

- `"user_ids[]": optional array of string`

  Filter to specific users by tagged user ID.

  maxItems: 100
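
As a minimal sketch of how these parameters combine, the helper below requests one row per user, day, and model. The function name `user_usage_daily` and the chosen filters are illustrative, and repeating an array parameter once per value is an assumption based on the `[]` suffix. The URL and headers match this endpoint's example request.

```bash
# Hypothetical helper: daily per-user usage, split by model.
# Usage: user_usage_daily STARTING_AT ENDING_AT
user_usage_daily() {
  # -G sends the parameters as a query string; -g turns off curl's [] globbing.
  # --data-urlencode escapes the value, so an offset such as +02:00 survives.
  # ending_at is required here because bucket_width is set.
  # Assumption: array parameters are repeated once per value.
  curl -sS -g -G https://api.anthropic.com/v1/organizations/analytics/user_usage_report \
    -H 'anthropic-version: 2026-10-21' \
    -H "Authorization: Bearer $ANTHROPIC_API_KEY" \
    --data-urlencode "starting_at=$1" \
    --data-urlencode "ending_at=$2" \
    -d 'bucket_width=1d' \
    -d 'group_by[]=model' \
    -d 'products[]=chat' \
    -d 'products[]=claude_code' \
    -d 'order_by=output_tokens' \
    -d 'limit=1000'
}
```

For example, `user_usage_daily 2026-09-01T00:00:00Z 2026-09-08T00:00:00Z` covers one week. A high `limit` helps here because each (user × day × model) row counts against it.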

#### Headers

- `"anthropic-version": optional string`

  The version of the Claude API you want to use.

  Read more in [versioning and version history](https://platform.claude.com/docs/en/api/versioning?sdk=http).

#### Returns

- `data: array of BetaAnalyticsUsageUsersItem`

  Rows for this page, ranked by `order_by` in the `order` direction. One row per user, or several per user when `group_by[]` or `bucket_width` breaks that user's usage or cost out across rows. Rows split out by `cost_type` or `token_type` (cost endpoint only) stay adjacent and are ranked as one unit.

  - `actor: BetaAnalyticsUserActor`

    The user this row's usage or cost is attributed to. Always a `user_actor`.

    - `BetaAnalyticsUserActor object`

      - `type: "user_actor"`

        Actor type. Always `"user_actor"`.

      - `deleted: boolean`

        True when the account has been deleted, or when the user is no longer a member of the organization or its associated organizations (for example, their membership was removed or they were deprovisioned via your identity provider). `email_address` and `name` follow the rules described on those fields. The `user_id` is still populated for reconciliation.

      - `email_address: string or null`

        The user's email address, including for most users who are no longer members of the organization or its associated organizations. Null when the account has been deleted and for system-minted service accounts, which have no person's mailbox behind them (check `name`). Can also be withheld (null) for a user who is no longer a member.

      - `name: string or null`

        The user's full name. Null when the user has not set a name. Returns `"Deleted User"` when the account itself has been deleted, or when the user is no longer a member of the organization or its associated organizations and the organization has chosen to hide the names of removed users. Otherwise, the name stays populated for removed users unless `email_address` is withheld, in which case the name is null too. Rows for system-minted service accounts show the service name (for example, `"Claude Security"`) or null.

      - `user_id: string`

        Tagged user ID.

  - `cache_creation: BetaCacheCreation`

    Input tokens used for cache creation, split by cache duration.

    - `ephemeral_1h_input_tokens: number`

      The number of input tokens used to create the 1-hour cache entry.

      default: 0, minimum: 0

    - `ephemeral_5m_input_tokens: number`

      The number of input tokens used to create the 5-minute cache entry.

      default: 0, minimum: 0

  - `cache_read_input_tokens: number`

    The number of input tokens read from the cache.

  - `claude_tag_category: BetaAnalyticsClaudeTagCategory or null`

    Claude Tag (Claude in Slack) spend category: `engaged` (a person addressed Claude in a channel or thread), `proactive` (Claude responded without being addressed), `scheduled` (a scheduled routine ran), `monitoring` (Claude watching a channel it was asked to monitor), or `dm` (direct messages with Claude). Populated only when `claude_tag_category` is in `group_by[]`; null for usage that is not Claude Tag. New categories may be added over time.

    - `"dm"`

    - `"engaged"`

    - `"monitoring"`

    - `"proactive"`

    - `"scheduled"`

  - `claude_tag_user_id: string or null`

    Slack user ID (for example `U0123ABCDEF`), not a claude.ai user ID, of the member the Claude Tag (Claude in Slack) usage is attributed to. Populated only when `claude_tag_user_id` is in `group_by[]`. Null for usage that is not Claude Tag and for Claude Tag usage that is not attributed to a single user (for example `monitoring`, and `proactive` usage Claude initiated), so per-user rows can sum to less than the Claude Tag total. This dimension cannot be combined with `group_by[]=rbac_group_id` or the `rbac_group_ids[]` filter.

  - `context_window: BetaAnalyticsContextWindow or null`

    Context-window pricing tier of the usage or cost. Null unless `context_window` is in `group_by[]`; it can also be null on grouped rows with no context-window tier, such as code execution.

    - `"0-200k"`

    - `"200k-1M"`

  - `ending_at: string or null`

    End of the row's UTC time bucket (exclusive), as an RFC 3339 timestamp; equal to `starting_at` plus one `bucket_width`. Null unless `bucket_width` is set.

    format: date-time

  - `inference_geo: "global" or "us" or null`

    Inference region of the usage or cost. Null unless `inference_geo` is in `group_by[]`; it can also be null on grouped rows where the region is not set (the rows that `inference_geos[]=not_available` matches).

    - `"global"`

    - `"us"`

  - `model: string or null`

    Model that produced the usage or cost, as a model name in the form the `models[]` filter accepts (for example, `claude-opus-5-5`). Null unless `model` is in `group_by[]`; it can also be null on grouped rows whose usage or cost is not attributed to a specific model, such as code execution or some flat fees.

  - `output_tokens: number`

    The number of output tokens generated.

  - `product: string or null`

    Product surface that produced the usage or cost. Null unless `product` is in `group_by[]`; it can also be null on grouped rows whose usage cannot be attributed to a known surface. Values include `chat`, `claude_code`, `cowork`, `office_agent`, `claude_in_chrome`, `claude_design`, `claude-tag`, `chat_cowork_unified`, `claude_meetings`, `science`, and `cc_security_autopatch`. Some unattributed usage is reported as `other`.

    `claude-tag` is Claude Tag, the Claude product in Slack.

    `chat_cowork_unified` is Chat and Cowork unified, Cowork's features inside claude.ai chat: chat and Cowork usage by a member who has it turned on is reported under this value instead of `chat` or `cowork`. This value is accepted as a filter only where Chat and Cowork unified is available.

    `claude_meetings` is work that Claude Meetings runs for the organization rather than for a user account. Some of that work is reported under `claude_code` instead, including work from before the organization's reports began to show `claude_meetings`. Other Claude Meetings usage, such as Claude using a member's connectors in a meeting, is reported as a member's own usage and not under `claude_meetings`.

    `science` is Claude Science. Use of the Claude Science plugin in chat and Cowork can be reported under `chat`, `cowork`, or `chat_cowork_unified` instead.

    `cc_security_autopatch` is work that Claude Security runs for the organization.

  - `rbac_group_id: string or null`

    RBAC group (team) the usage is attributed to, in the public tagged `rbac_group_...` form. The activity resources use the same form for this key, so a team has one ID across resources and the value round-trips as an `rbac_group_ids[]` filter value. Populated only when `rbac_group_id` is in `group_by[]`. Attribution uses any-membership semantics: a user in several groups contributes their full usage to each of those groups' rows, so the named-group rows overlap and their sum can exceed the organization total. A null value marks the single unassigned row: users in no group on that (UTC) day. For the true organization total, run the same query without `group_by[]`.

  - `requests: number or null`

    Number of API requests in this row's scope. For sandbox / code-execution events, this counts execution spans rather than HTTP requests (these rows surface with `product: null`).

  - `server_tool_use: BetaAnalyticsServerToolUse`

    Server-side tool usage metrics.

    - `web_search_requests: number`

      The number of web search requests made.

  - `slack_channel_id: string or null`

    Slack channel the usage originated from. Populated only when `slack_channel_id` is in `group_by[]`; null for usage outside Slack, for some Claude Tag usage that has no channel recorded, and for usage recorded before channel attribution was enabled.

  - `speed: "fast" or "standard" or null`

    Inference speed mode of the usage or cost: `fast` or `standard`. Null unless `speed` is in `group_by[]`.

    - `"fast"`

    - `"standard"`

  - `starting_at: string or null`

    Start of the row's UTC time bucket (inclusive), as an RFC 3339 timestamp. Null unless `bucket_width` is set; without `bucket_width`, each row aggregates the whole requested range, with the `starting_at` and `ending_at` parameters each rounded down to the hour.

    format: date-time

  - `total_tokens: number`

    Total token count across all token types. This is the value the default `order_by` (`total_tokens`) sorts on.

  - `uncached_input_tokens: number`

    The number of uncached input tokens processed.

- `data_refreshed_at: string or null`

  RFC 3339 timestamp of the export this response was served from. Null when no export yet covers any part of the requested range, in which case `data` is empty. Data beyond this watermark is incomplete; for stable results, set `ending_at` to this value or earlier. Data is typically refreshed every 4 hours. Values can be revised as late events arrive and reconciliation runs, until about 7 days after the end of the calendar month the usage falls in; for example, values for October 1 can change until about November 7.

  format: date-time

- `has_more: boolean`

  Whether another page is available. When true, pass `next_page` as the `page` parameter to fetch it.

- `next_page: string or null`

  Opaque cursor for the next page, or null when `has_more` is false. Pass it as the `page` parameter, keeping the other parameters unchanged. A cursor can expire after the underlying data refreshes; the request then returns HTTP 410 and pagination must restart from the first page.

- `organization_id: string`

  ID of the organization.
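
The `has_more`, `next_page`, and HTTP 410 rules can be sketched as a loop that saves each page to disk and starts over when a cursor expires. The function name, the `page-N.json` file layout, and the cap of three restarts are assumptions. The `grep` and `sed` extraction assumes the cursor contains no double quotes; a production script would more likely use a JSON parser.

```bash
# Hypothetical helper: write every page to OUTDIR/page-N.json.
# Usage: fetch_all_pages STARTING_AT ENDING_AT OUTDIR
fetch_all_pages() {
  start=$1 end=$2 outdir=$3
  page='' n=0 restarts=0
  mkdir -p "$outdir"
  while :; do
    n=$((n + 1))
    file="$outdir/page-$n.json"
    # Add the cursor only after the first page; other parameters stay unchanged.
    if [ -n "$page" ]; then set -- --data-urlencode "page=$page"; else set --; fi
    status=$(curl -sS -G -o "$file" -w '%{http_code}' \
      https://api.anthropic.com/v1/organizations/analytics/user_usage_report \
      -H 'anthropic-version: 2026-10-21' \
      -H "Authorization: Bearer $ANTHROPIC_API_KEY" \
      --data-urlencode "starting_at=$start" \
      --data-urlencode "ending_at=$end" \
      "$@") || return 1
    if [ "$status" = 410 ]; then
      # Cursor expired: discard saved pages and restart (assumed cap: 3 restarts).
      restarts=$((restarts + 1))
      [ "$restarts" -le 3 ] || return 1
      rm -f "$outdir"/page-*.json
      page='' n=0
      continue
    fi
    [ "$status" = 200 ] || return 1
    # Stop once the response no longer reports has_more: true.
    grep -q '"has_more": *true' "$file" || return 0
    # Assumption: the cursor contains no double quotes.
    page=$(sed -n 's/.*"next_page": *"\([^"]*\)".*/\1/p' "$file")
    [ -n "$page" ] || return 1
  done
}
```

Discarding saved pages on a 410 avoids mixing rows from before and after a data refresh.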

#### Example

```bash
curl -G https://api.anthropic.com/v1/organizations/analytics/user_usage_report \
    -H 'anthropic-version: 2026-10-21' \
    -H "Authorization: Bearer $ANTHROPIC_API_KEY" \
    -d 'starting_at=2026-09-01T00:00:00Z'
```

##### Response (200)

```json
{
  "data": [
    {
      "actor": {
        "deleted": true,
        "email_address": "jane@example.com",
        "name": "Jane Smith",
        "type": "user_actor",
        "user_id": "user_01AbCdEfGhIjKlMnOpQrSt"
      },
      "cache_creation": {
        "ephemeral_1h_input_tokens": 0,
        "ephemeral_5m_input_tokens": 0
      },
      "cache_read_input_tokens": 3200000,
      "claude_tag_category": "dm",
      "claude_tag_user_id": "U0123ABCDEF",
      "context_window": "0-200k",
      "ending_at": "2019-12-27T18:11:19.117Z",
      "inference_geo": "global",
      "model": "claude-opus-5-5",
      "output_tokens": 891000,
      "product": "chat",
      "rbac_group_id": "rbac_group_012rppKaSVsmTo6NqRDXQXNF",
      "requests": 128,
      "server_tool_use": {
        "web_search_requests": 10
      },
      "slack_channel_id": "C0123ABCDEF",
      "speed": "fast",
      "starting_at": "2019-12-27T18:11:19.117Z",
      "total_tokens": 5377000,
      "uncached_input_tokens": 1284500
    }
  ],
  "data_refreshed_at": "2019-12-27T18:11:19.117Z",
  "has_more": true,
  "next_page": "next_page",
  "organization_id": "org_013FP9SaFPBg7Kw7fetjn6cF"
}
```
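
Two checks follow from `data_refreshed_at`: clamping `ending_at` to the watermark, and estimating when a day's values stop being revised. The sketch below uses hypothetical helper names, treats "about 7 days after the end of the calendar month" as the 7th of the next month, and assumes both timestamps are UTC (`Z`) with the same precision so that text order equals time order.

```bash
# Hypothetical helper: the earlier of a desired ending_at and data_refreshed_at.
# Assumption: both are UTC "Z" timestamps with the same precision.
# Fails when the watermark is empty (a null data_refreshed_at).
stable_ending_at() {
  [ -n "$2" ] || return 1
  printf '%s\n%s\n' "$1" "$2" | LC_ALL=C sort | head -n 1
}

# Hypothetical helper: approximate date after which values for YYYY-MM-DD settle.
# Assumption: "about 7 days after month end" means the 7th of the next month.
approx_final_date() {
  echo "$1" | awk -F- '{
    y = $1; m = $2 + 1
    if (m > 12) { m = 1; y++ }   # December rolls over to January
    printf "%04d-%02d-07\n", y, m
  }'
}

stable_ending_at 2026-09-08T00:00:00Z 2026-09-05T12:00:00Z   # 2026-09-05T12:00:00Z
approx_final_date 2026-10-01                                 # 2026-11-07
```

Clamping avoids the incomplete data past the watermark, but values before it can still change until roughly the estimated date.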

## Analytics › Cost Report

### Get Cost Over Time

**GET** `/v1/organizations/analytics/cost_report`

[Legacy] Get cost in USD over time across a date range.

Returns cost bucketed by minute, hour, or day, optionally broken down by one or more `group_by[]` dimensions, such as model or cost type. Available to organizations on a Claude Enterprise plan. Requires an API key with the `read:analytics` scope.

This endpoint is one of the legacy Claude Enterprise usage and cost reports. For new integrations, use [`GET /v1/organizations/analytics/cost`](https://platform.claude.com/docs/en/api/beta/organization/analytics/cost/list?sdk=http) in the Usage and Cost Analytics API instead. To move an existing integration, see [Migrate from the Claude Enterprise usage and cost reports](https://platform.claude.com/docs/en/manage-claude/usage-cost-analytics-api?sdk=http#migrate-from-enterprise-analytics-reports).
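
A minimal sketch of a bucketed, grouped request: hourly cost broken down by model and cost type. The function name `hourly_cost` is illustrative, and repeating `group_by[]` once per dimension is an assumption based on the `[]` suffix.

```bash
# Hypothetical helper: hourly cost, one row per (model, cost type) in each bucket.
# Usage: hourly_cost STARTING_AT ENDING_AT
hourly_cost() {
  # limit=168 is the cap for 1h buckets: 7 days x 24 hours fit on one page.
  # Assumption: group_by[] is repeated once per dimension.
  curl -sS -g -G https://api.anthropic.com/v1/organizations/analytics/cost_report \
    -H 'anthropic-version: 2026-10-21' \
    -H "Authorization: Bearer $ANTHROPIC_API_KEY" \
    --data-urlencode "starting_at=$1" \
    --data-urlencode "ending_at=$2" \
    -d 'bucket_width=1h' \
    -d 'group_by[]=model' \
    -d 'group_by[]=cost_type' \
    -d 'limit=168'
}
```

For example, `hourly_cost 2026-09-01T00:00:00Z 2026-09-08T00:00:00Z`. Because the request groups by `cost_type`, `requests` is null on the returned rows.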

#### Query parameters

- `starting_at: string`

  Start of range, inclusive, as an RFC 3339 timestamp that includes a time zone. Must be no earlier than 2026-01-01T00:00:00Z and, on the first page, must fall on a UTC day no more than 456 days before the current UTC day.

  format: date-time

- `bucket_width: optional "1d" or "1h" or "1m"`

  Time-bucket granularity. Defaults to `1d`.

  default: 1d

  - `"1d"`

  - `"1h"`

  - `"1m"`

- `"claude_tag_categories[]": optional array of BetaAnalyticsClaudeTagCategory`

  Filter to Claude Tag (Claude in Slack) usage in specific spend categories. Usage with no category never matches. Use `group_by[]=claude_tag_category` to break out per-category values.

  maxItems: 100

  - `"dm"`

  - `"engaged"`

  - `"monitoring"`

  - `"proactive"`

  - `"scheduled"`

- `"claude_tag_user_ids[]": optional array of string`

  Filter to Claude Tag (Claude in Slack) usage attributed to specific Slack users, by Slack user ID (for example `U0123ABCDEF`), not claude.ai user ID. Usage that is not Claude Tag, and Claude Tag usage not attributed to a single user, never matches. Use `group_by[]=claude_tag_user_id` to break out per-user values.

  maxItems: 100

- `"context_windows[]": optional array of BetaAnalyticsContextWindow`

  Filter to specific context-window pricing tiers. Use `group_by[]=context_window` to break out per-tier values.

  maxItems: 100

  - `"0-200k"`

  - `"200k-1M"`

- `ending_at: optional string`

  End of range, exclusive. When omitted, defaults to the earlier of now and `starting_at` + 31 days. The range may span at most 31 days. A `starting_at` or `ending_at` in the last second of a minute, such as 23:59:59, counts as the start of the next minute.

  format: date-time

- `"group_by[]": optional array of "claude_tag_category" or "claude_tag_user_id" or "context_window" or 8 more`

  Dimensions to break each time bucket out by. Defaults to no grouping (one total per bucket). Each bucket reports at most its top 100 groups; a group beyond that cap has no row in that bucket (there is no remainder row), so grouped buckets are not exhaustive when a dimension has more than 100 distinct values.

  maxItems: 100

  - `"claude_tag_category"`

  - `"claude_tag_user_id"`

  - `"context_window"`

  - `"cost_type"`

  - `"inference_geo"`

  - `"model"`

  - `"product"`

  - `"rbac_group_id"`

  - `"slack_channel_id"`

  - `"speed"`

  - `"token_type"`

- `"inference_geos[]": optional array of BetaAnalyticsInferenceGeoFilter`

  Filter to specific inference regions. `not_available` matches rows where the region is unset. Use `group_by[]=inference_geo` to break out per-region values.

  maxItems: 100

  - `"global"`

  - `"not_available"`

  - `"us"`

- `limit: optional number`

  Maximum number of time buckets per page. Defaults and caps vary by `bucket_width` (`1d`: default 7, max 31; `1h`: default 24, max 168; `1m`: default 60, max 256).

  minimum: 1

- `"models[]": optional array of string`

  Models to include. Defaults to all models. Use `group_by[]=model` to break out per-model values.

  maxItems: 100

- `page: optional string`

  Opaque cursor from a previous response's `next_page` field.

- `"products[]": optional array of BetaAnalyticsProductFilter`

  Product surfaces to include. Defaults to all products. Use `group_by[]=product` to break out per-product values.

  maxItems: 100

  - `"chat"`

  - `"chat_cowork_unified"`

  - `"claude-tag"`

  - `"claude_code"`

  - `"claude_design"`

  - `"claude_in_chrome"`

  - `"claude_meetings"`

  - `"cowork"`

  - `"office_agent"`

  - `"science"`

- `"rbac_group_ids[]": optional array of string`

  Filter to usage attributed to specific RBAC groups. Accepts tagged RBAC group IDs (`rbac_group_...`) or bare group UUIDs. A row matches when the user belonged to any of the listed groups on the (UTC) day the usage occurred; usage with no group attribution never matches.

  maxItems: 100

- `"slack_channel_ids[]": optional array of string`

  Filter to usage originating from specific Slack channels. Use `group_by[]=slack_channel_id` to break out per-channel values.

  maxItems: 100

- `"speeds[]": optional array of "fast" or "standard"`

  Filter to fast or standard inference mode. Use `group_by[]=speed` to break out per-mode values.

  maxItems: 100

  - `"fast"`

  - `"standard"`

- `"user_ids[]": optional array of string`

  Filter to specific users by tagged user ID.

  maxItems: 100
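
The range and `limit` rules above can be worked through as arithmetic on Unix epoch seconds. This is a client-side estimate, not the server's logic: the helper names are hypothetical, timestamps are assumed to be whole seconds, and the range is assumed to start on a bucket boundary.

```bash
DAY=86400

# Hypothetical helper: a time in the last second of a minute (:59) counts as
# the start of the next minute. Assumption: whole-second timestamps.
snap_boundary() {
  if [ $(( $1 % 60 )) -eq 59 ]; then echo $(( $1 + 1 )); else echo "$1"; fi
}

# Hypothetical helper: default ending_at is the earlier of NOW and START + 31 days.
# Usage: default_ending_at START NOW
default_ending_at() {
  cap=$(( $1 + 31 * DAY ))
  if [ "$2" -lt "$cap" ]; then echo "$2"; else echo "$cap"; fi
}

# Hypothetical helper: pages needed, or failure if the range exceeds 31 days.
# Assumption: START falls on a bucket boundary.
# Usage: pages_needed START END BUCKET_SECONDS LIMIT
pages_needed() {
  s=$(snap_boundary "$1")
  e=$(snap_boundary "$2")
  [ $(( e - s )) -le $(( 31 * DAY )) ] || return 1
  buckets=$(( (e - s + $3 - 1) / $3 ))   # ceiling division
  echo $(( (buckets + $4 - 1) / $4 ))
}

# 2026-09-01T00:00:00Z through 2026-09-30T23:59:59Z snaps to 30 daily buckets.
pages_needed 1788220800 1790812799 "$DAY" 7    # 5 (default limit for 1d)
pages_needed 1788220800 1790812799 "$DAY" 31   # 1 (maximum limit for 1d)
```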

#### Headers

- `"anthropic-version": optional string`

  The version of the Claude API you want to use.

  Read more in [versioning and version history](https://platform.claude.com/docs/en/api/versioning?sdk=http).

#### Returns

- `data: array of BetaAnalyticsCostReportTimeBucket`

  Time buckets for this page, oldest first: one per `bucket_width` interval, including intervals with no data (their `results` list is empty). A page holds at most `limit` buckets.

  - `ending_at: string`

    End of the time bucket (exclusive) in RFC 3339 format.

    format: date-time

  - `results: array of BetaAnalyticsCostBucketedResult`

    Rows for this time bucket. Empty when the bucket has no data; otherwise a single combined row when `group_by[]` is omitted, or one row per group (subject to the per-bucket group cap described on the `group_by[]` parameter).

    - `amount: string`

      Cost after discounts and before credits, in fractional cents.

    - `claude_tag_category: BetaAnalyticsClaudeTagCategory or null`

      Claude Tag (Claude in Slack) spend category: `engaged` (a person addressed Claude in a channel or thread), `proactive` (Claude responded without being addressed), `scheduled` (a scheduled routine ran), `monitoring` (Claude watching a channel it was asked to monitor), or `dm` (direct messages with Claude). Populated only when `claude_tag_category` is in `group_by[]`; null for usage that is not Claude Tag. New categories may be added over time.

      - `"dm"`

      - `"engaged"`

      - `"monitoring"`

      - `"proactive"`

      - `"scheduled"`

    - `claude_tag_user_id: string or null`

      Slack user ID (for example `U0123ABCDEF`), not a claude.ai user ID, of the member the Claude Tag (Claude in Slack) usage is attributed to. Populated only when `claude_tag_user_id` is in `group_by[]`. Null for usage that is not Claude Tag and for Claude Tag usage that is not attributed to a single user (for example `monitoring`, and `proactive` usage Claude initiated), so per-user rows can sum to less than the Claude Tag total. This dimension cannot be combined with `group_by[]=rbac_group_id` or the `rbac_group_ids[]` filter.

    - `context_window: BetaAnalyticsContextWindow or null`

      Context-window pricing tier of the usage or cost. Null unless `context_window` is in `group_by[]`; it can also be null on grouped rows with no context-window tier, such as code execution.

      - `"0-200k"`

      - `"200k-1M"`

    - `cost_type: BetaAnalyticsCostType or null`

      Cost component when `cost_type` is in `group_by[]`; null otherwise, in which case `amount` is the combined total.

      - `"code_execution"`

      - `"tokens"`

      - `"web_search"`

    - `currency: string`

      Currency code for the cost amount. Currently always `"USD"`.

      default: USD

    - `inference_geo: "global" or "us" or null`

      Inference region of the usage or cost. Null unless `inference_geo` is in `group_by[]`; it can also be null on grouped rows where the region is not set (the rows that `inference_geos[]=not_available` matches).

      - `"global"`

      - `"us"`

    - `list_amount: string`

      List-price amount (pre-discount) in fractional cents.

    - `model: string or null`

      Model that produced the usage or cost, as a model name in the form the `models[]` filter accepts (for example, `claude-opus-5-5`). Null unless `model` is in `group_by[]`; it can also be null on grouped rows whose usage or cost is not attributed to a specific model, such as code execution or some flat fees.

    - `product: string or null`

      Product surface that produced the usage or cost. Null unless `product` is in `group_by[]`; it can also be null on grouped rows whose usage cannot be attributed to a known surface. Values include `chat`, `claude_code`, `cowork`, `office_agent`, `claude_in_chrome`, `claude_design`, `claude-tag`, `chat_cowork_unified`, `claude_meetings`, `science`, and `cc_security_autopatch`. Some unattributed usage is reported as `other`.

      `claude-tag` is Claude Tag, the Claude product in Slack.

      `chat_cowork_unified` is Chat and Cowork unified, Cowork's features inside claude.ai chat: chat and Cowork usage by a member who has it turned on is reported under this value instead of `chat` or `cowork`. This value is accepted as a filter only where Chat and Cowork unified is available.

      `claude_meetings` is work that Claude Meetings runs for the organization rather than for a user account. Some of that work is reported under `claude_code` instead, including work from before the organization's reports began to show `claude_meetings`. Other Claude Meetings usage, such as Claude using a member's connectors in a meeting, is reported as a member's own usage and not under `claude_meetings`.

      `science` is Claude Science. Use of the Claude Science plugin in chat and Cowork can be reported under `chat`, `cowork`, or `chat_cowork_unified` instead.

      `cc_security_autopatch` is work that Claude Security runs for the organization.

    - `rbac_group_id: string or null`

      RBAC group (team) the usage is attributed to, in the public tagged `rbac_group_...` form. The activity resources use the same form for this key, so a team has one ID across resources and the value round-trips as an `rbac_group_ids[]` filter value. Populated only when `rbac_group_id` is in `group_by[]`. Attribution uses any-membership semantics: a user in several groups contributes their full usage to each of those groups' rows, so the named-group rows overlap and their sum can exceed the organization total. A null value marks the single unassigned row: users in no group on that (UTC) day. For the true organization total, run the same query without `group_by[]`.

    - `requests: number or null`

      Number of API requests in this row's scope. Null when `group_by[]` includes `cost_type` or `token_type` (the count has no per-component attribution; read it from the ungrouped response). For sandbox / code-execution events, this counts execution spans rather than HTTP requests (these rows surface with `product: null`).

    - `slack_channel_id: string or null`

      Slack channel the usage originated from. Populated only when `slack_channel_id` is in `group_by[]`; null for usage outside Slack, for some Claude Tag usage that has no channel recorded, and for usage recorded before channel attribution was enabled.

    - `speed: "fast" or "standard" or null`

      Inference speed mode of the usage or cost: `fast` or `standard`. Null unless `speed` is in `group_by[]`.

      - `"fast"`

      - `"standard"`

    - `token_type: BetaAnalyticsTokenType or null`

      Token type when `group_by[]=token_type` and `cost_type=tokens`; null otherwise.

      - `"cache_creation.ephemeral_1h_input_tokens"`

      - `"cache_creation.ephemeral_5m_input_tokens"`

      - `"cache_read_input_tokens"`

      - `"output_tokens"`

      - `"uncached_input_tokens"`

  - `starting_at: string`

    Start of the time bucket (inclusive) in RFC 3339 format.

    format: date-time

- `data_refreshed_at: string or null`

  RFC 3339 timestamp of the newest data refresh this request reads, determined when the first page is served. Later pages return the same value unless the first page returned null. Null when no export yet covers any part of the requested range, in which case every bucket's `results` list is empty. Buckets beyond this watermark are incomplete; for stable results, set `ending_at` to this value or earlier. Data is typically refreshed every 4 hours. Values can be revised as late events arrive and reconciliation runs, until about 7 days after the end of the calendar month the usage falls in; for example, values for October 1 can change until about November 7.

  format: date-time

- `has_more: boolean`

  Whether another page is available. When true, pass `next_page` as the `page` parameter to fetch it.

- `next_page: string or null`

  Opaque cursor for the next page, or null when `has_more` is false. Pass it as the `page` parameter, keeping the other parameters unchanged. A cursor can expire after the underlying data refreshes; the request then returns HTTP 410 and pagination must restart from the first page.

- `organization_id: string`

  ID of the organization.
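
`amount` and `list_amount` are strings in fractional cents, so they need converting before display. The sketch below assumes each string is a plain decimal number of cents; the helper names and input values are made up for illustration.

```bash
# Hypothetical helper: sum amounts (cents, one per line on stdin) and print USD.
# Assumption: each line is a plain decimal number of cents.
total_usd() {
  LC_ALL=C awk '{ cents += $1 } END { printf "%.4f\n", cents / 100 }'
}

# Hypothetical helper: discount in USD, as list_amount minus amount.
# Usage: discount_usd LIST_AMOUNT AMOUNT
discount_usd() {
  LC_ALL=C awk -v list="$1" -v net="$2" 'BEGIN { printf "%.4f\n", (list - net) / 100 }'
}

printf '%s\n' 12000 345.5 | total_usd   # 123.4550
discount_usd 15000 12345.5              # 26.5450
```

Summing in cents and rounding once at the end keeps per-row rounding from accumulating. `awk` uses floating point, so billing reconciliation may call for a decimal type instead.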

#### Example

```bash
curl -G https://api.anthropic.com/v1/organizations/analytics/cost_report \
    -H 'anthropic-version: 2026-10-21' \
    -H "Authorization: Bearer $ANTHROPIC_API_KEY" \
    -d 'starting_at=2026-09-01T00:00:00Z'
```

##### Response (200)

```json
{
  "data": [
    {
      "ending_at": "2019-12-27T18:11:19.117Z",
      "results": [
        {
          "amount": "amount",
          "claude_tag_category": "dm",
          "claude_tag_user_id": "U0123ABCDEF",
          "context_window": "0-200k",
          "cost_type": "code_execution",
          "currency": "USD",
          "inference_geo": "global",
          "list_amount": "list_amount",
          "model": "claude-opus-5-5",
          "product": "chat",
          "rbac_group_id": "rbac_group_012rppKaSVsmTo6NqRDXQXNF",
          "requests": 0,
          "slack_channel_id": "C0123ABCDEF",
          "speed": "fast",
          "token_type": "cache_creation.ephemeral_1h_input_tokens"
        }
      ],
      "starting_at": "2019-12-27T18:11:19.117Z"
    }
  ],
  "data_refreshed_at": "2019-12-27T18:11:19.117Z",
  "has_more": true,
  "next_page": "next_page",
  "organization_id": "org_013FP9SaFPBg7Kw7fetjn6cF"
}
```
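
Grouped rows do not always add up to a bucket's total: the 100-group cap can drop rows, and `rbac_group_id` rows overlap. One way to spot this, sketched below with a hypothetical helper and made-up amounts, is to subtract the grouped sum from the same bucket's ungrouped `amount`.

```bash
# Hypothetical helper: ungrouped total minus the sum of grouped amounts (stdin).
# Positive: the grouped rows miss some cost (for example, groups beyond the top 100).
# Negative: the grouped rows overlap (for example, users in several RBAC groups).
# Usage: grouped_gap UNGROUPED_TOTAL < amounts
grouped_gap() {
  LC_ALL=C awk -v total="$1" '{ sum += $1 } END { printf "%.2f\n", total - sum }'
}

# Made-up amounts in cents.
printf '%s\n' 600 300 | grouped_gap 1000       # 100.00
# Two overlapping RBAC groups (700, 500) plus the unassigned row (100).
printf '%s\n' 700 500 100 | grouped_gap 1000   # -300.00
```

With `rbac_group_id`, dropped rows and overlap can offset each other, so a gap of zero does not prove the grouped rows are exhaustive.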

## Analytics › User Cost Report

### Get Per-User Cost

**GET** `/v1/organizations/analytics/user_cost_report`

[Legacy] Get per-user cost in USD across a date range.

Returns cost per user, ranked by spend; `group_by[]` or `bucket_width` splits a user across several rows. Use this to see which users account for the most cost.

Only cost attributed to a user account is included, so cost with no user account, such as Code Review usage and Claude Tag usage in Slack channels, is left out. Claude Tag one-to-one direct messages are included, with product `claude-tag`, only for members who have connected a Claude account. To see all cost by product, call `GET /v1/organizations/analytics/cost_report` with `group_by[]=product`.

Available to organizations on a Claude Enterprise plan. Requires an API key with the `read:analytics` scope.

This endpoint is one of the legacy Claude Enterprise usage and cost reports. For new integrations, use [`GET /v1/organizations/analytics/cost`](https://platform.claude.com/docs/en/api/beta/organization/analytics/cost/list?sdk=http) in the Usage and Cost Analytics API instead. To move an existing integration, see [Migrate from the Claude Enterprise usage and cost reports](https://platform.claude.com/docs/en/manage-claude/usage-cost-analytics-api?sdk=http#migrate-from-enterprise-analytics-reports).
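
To see how much cost the per-user report leaves out, one option is to run the same product breakdown against both cost reports and compare the totals. The sketch below uses a hypothetical helper, `cost_by_product`, and fetches only the first page of each report.

```bash
# Hypothetical helper: first page of a cost report, grouped by product.
# REPORT is cost_report (all cost) or user_cost_report (user-attributed cost only).
# Usage: cost_by_product REPORT STARTING_AT ENDING_AT
cost_by_product() {
  curl -sS -g -G "https://api.anthropic.com/v1/organizations/analytics/$1" \
    -H 'anthropic-version: 2026-10-21' \
    -H "Authorization: Bearer $ANTHROPIC_API_KEY" \
    --data-urlencode "starting_at=$2" \
    --data-urlencode "ending_at=$3" \
    -d 'group_by[]=product'
}
```

Call it once with `cost_report` and once with `user_cost_report` over the same hour-aligned range. After paging through both, the per-product difference should approximate the cost that has no user account.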

#### Query parameters

- `starting_at: string`

  Start of range, inclusive, as an RFC 3339 timestamp that includes a time zone. Must be no earlier than 2026-01-01T00:00:00Z and, on the first page, must fall on a UTC day no more than 456 days before the current UTC day.

  format: date-time

- `bucket_width: optional "1d" or "1h" or "1m"`

  Time-bucket granularity. When set, each row's `starting_at` and `ending_at` are populated and one actor may span several rows (one per time bucket with usage). Each of those rows counts toward `limit`, so one page can return multiple rows for the same actor. The `ending_at` parameter is required when `bucket_width` is set, and with `bucket_width="1m"` the range may span at most 24 hours. When `bucket_width` is omitted, each row aggregates the whole requested range, with the `starting_at` and `ending_at` parameters each rounded down to the hour.

  - `"1d"`

  - `"1h"`

  - `"1m"`

- `"claude_tag_categories[]": optional array of BetaAnalyticsClaudeTagCategory`

  Filter to Claude Tag (Claude in Slack) usage in specific spend categories. Usage with no category never matches. Use `group_by[]=claude_tag_category` to break out per-category values.

  maxItems: 100

  - `"dm"`

  - `"engaged"`

  - `"monitoring"`

  - `"proactive"`

  - `"scheduled"`

- `"claude_tag_user_ids[]": optional array of string`

  Filter to Claude Tag (Claude in Slack) usage attributed to specific Slack users, by Slack user ID (for example `U0123ABCDEF`), not claude.ai user ID. Usage that is not Claude Tag, and Claude Tag usage not attributed to a single user, never matches. Use `group_by[]=claude_tag_user_id` to break out per-user values.

  maxItems: 100

- `"context_windows[]": optional array of BetaAnalyticsContextWindow`

  Filter to specific context-window pricing tiers. Use `group_by[]=context_window` to break out per-tier values.

  maxItems: 100

  - `"0-200k"`

  - `"200k-1M"`

- `ending_at: optional string`

  End of range, exclusive. When omitted, defaults to the earlier of now and `starting_at` + 31 days. The range may span at most 31 days. A `starting_at` or `ending_at` in the last second of a minute, such as 23:59:59, counts as the start of the next minute.

  format: date-time

- `exclude_deleted_users: optional boolean`

  If true, omit rows for users who are deleted (`deleted: true`). A page may contain fewer than `limit` rows; use `has_more` and `next_page` to paginate as usual.

  default: false

- `"group_by[]": optional array of "claude_tag_category" or "claude_tag_user_id" or "context_window" or 8 more`

  Break each actor's row out by the given dimensions. Accepts the same values as the bucketed `/cost_report` endpoint. The `product`, `model`, `context_window`, `inference_geo`, and `speed` dimensions count toward `limit`, as does the time bucket when `bucket_width` is set.

  `cost_type` and `token_type` do not count toward `limit`. `cost_type` returns one row per cost component (tokens, web search, code execution). `token_type` returns one row per token type, each with `cost_type: "tokens"`. Combining both returns the per-token-type rows plus the web-search and code-execution rows. A page can therefore contain more rows than `limit` when `cost_type` or `token_type` is requested.

  maxItems: 100

  - `"claude_tag_category"`

  - `"claude_tag_user_id"`

  - `"context_window"`

  - `"cost_type"`

  - `"inference_geo"`

  - `"model"`

  - `"product"`

  - `"rbac_group_id"`

  - `"slack_channel_id"`

  - `"speed"`

  - `"token_type"`

- `"inference_geos[]": optional array of BetaAnalyticsInferenceGeoFilter`

  Filter to specific inference regions. `not_available` matches rows where the region is unset. Use `group_by[]=inference_geo` to break out per-region values.

  maxItems: 100

  - `"global"`

  - `"not_available"`

  - `"us"`

- `limit: optional number`

  Number of rows per page (1-1000, default 20). Each actor takes one row unless `group_by[]` or `bucket_width` splits the actor across rows. Fan-out rows from `cost_type` or `token_type` (cost endpoint only) are the exception: they do not count toward this limit, so `data` can exceed it.

  default: 20, minimum: 1, maximum: 1000

- `"models[]": optional array of string`

  Models to include. Defaults to all models. Use `group_by[]=model` to break out per-model values.

  maxItems: 100

- `order: optional "asc" or "desc"`

  Sort direction. Defaults to `desc`.

  default: desc

  - `"asc"`

  - `"desc"`

- `order_by: optional "amount" or "list_amount"`

  Metric to rank actors by. Defaults to `amount`.

  default: amount

  - `"amount"`

  - `"list_amount"`

- `page: optional string`

  Opaque cursor from a previous response's `next_page` field.

- `"products[]": optional array of BetaAnalyticsProductFilter`

  Product surfaces to include. Defaults to all products. Use `group_by[]=product` to break out per-product values.

  maxItems: 100

  - `"chat"`

  - `"chat_cowork_unified"`

  - `"claude-tag"`

  - `"claude_code"`

  - `"claude_design"`

  - `"claude_in_chrome"`

  - `"claude_meetings"`

  - `"cowork"`

  - `"office_agent"`

  - `"science"`

- `"rbac_group_ids[]": optional array of string`

  Filter to usage attributed to specific RBAC groups. Accepts tagged RBAC group IDs (`rbac_group_...`) or bare group UUIDs. A row matches when the user belonged to any of the listed groups on the (UTC) day the usage occurred; usage with no group attribution never matches.

  maxItems: 100

- `"slack_channel_ids[]": optional array of string`

  Filter to usage originating from specific Slack channels. Use `group_by[]=slack_channel_id` to break out per-channel values.

  maxItems: 100

- `"speeds[]": optional array of "fast" or "standard"`

  Filter to fast or standard inference mode. Use `group_by[]=speed` to break out per-mode values.

  maxItems: 100

  - `"fast"`

  - `"standard"`

- `"user_ids[]": optional array of string`

  Filter to specific users by tagged user ID.

  maxItems: 100
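
The range rules for `starting_at`, `ending_at`, and `bucket_width` interact, so it can help to check them before sending a first-page request. This is a minimal client-side sketch: `to_epoch` and `check_range` are hypothetical helpers, and GNU `date` is assumed.

```bash
# Hypothetical helpers; assumes GNU date (the -d option).

# Convert an RFC 3339 timestamp to epoch seconds.
to_epoch() {
  local t
  t=$(date -u -d "$1" +%s) || return 1
  # The last second of a minute counts as the start of the next minute.
  if (( t % 60 == 59 )); then t=$(( t + 1 )); fi
  echo "$t"
}

# Usage: check_range STARTING_AT [ENDING_AT] [BUCKET_WIDTH] [NOW]
# Prints "ok" or the first rule violated. NOW defaults to the current time.
check_range() {
  local day=86400 width=${3:-} start end now earliest
  start=$(to_epoch "$1") || return 1
  now=$(date -u -d "${4:-now}" +%s) || return 1
  earliest=$(date -u -d 2026-01-01T00:00:00Z +%s)

  if (( start < earliest )); then
    echo "starting_at is before 2026-01-01"; return 1
  fi
  # Integer division by 86400 gives the UTC day number.
  if (( now / day - start / day > 456 )); then
    echo "starting_at is more than 456 days ago"; return 1
  fi
  if [[ -z ${2:-} ]]; then
    if [[ -n $width ]]; then
      echo "ending_at is required with bucket_width"; return 1
    fi
    echo "ok"; return 0
  fi

  end=$(to_epoch "$2") || return 1
  if (( end - start > 31 * day )); then
    echo "range exceeds 31 days"; return 1
  fi
  if [[ $width == 1m ]] && (( end - start > day )); then
    echo "range exceeds 24 hours for 1m buckets"; return 1
  fi
  echo "ok"
}

# 23:59:59 rounds up to midnight, giving exactly 24 hours.
check_range 2026-09-01T00:00:00Z 2026-09-01T23:59:59Z 1m 2026-09-15T00:00:00Z  # prints: ok
```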
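
Because `cost_type` and `token_type` rows do not count toward `limit`, a client that sizes buffers by `limit` can undercount. The sketch below estimates an upper bound on rows per page. `max_rows_per_page` is a hypothetical helper; it assumes the three cost components and five token types listed on this page, and that every other `group_by[]` dimension counts toward `limit`.

```bash
# Hypothetical helper. Usage: max_rows_per_page LIMIT [GROUP_BY...]
max_rows_per_page() {
  local limit=$1 by_cost=0 by_token=0 fan_out=1 dim
  shift
  for dim in "$@"; do
    case $dim in
      cost_type)  by_cost=1 ;;
      token_type) by_token=1 ;;
    esac
  done

  if (( by_cost && by_token )); then
    fan_out=7  # 5 token types (assumed) + web search + code execution
  elif (( by_token )); then
    fan_out=5  # one row per token type (assumed count)
  elif (( by_cost )); then
    fan_out=3  # tokens, web search, code execution
  fi
  echo $(( limit * fan_out ))
}

max_rows_per_page 20 model                 # prints: 20
max_rows_per_page 20 cost_type token_type  # prints: 140
```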

#### Headers

- `"anthropic-version": optional string`

  The version of the Claude API you want to use.

  For details on versioning and the version history, see the [versioning documentation](https://platform.claude.com/docs/en/api/versioning?sdk=http).

#### Returns

- `data: array of BetaAnalyticsCostUsersItem`

  Rows for this page, ranked by `order_by` in the `order` direction. One row per user, or several per user when `group_by[]` or `bucket_width` breaks that user's usage or cost out across rows. Rows split out by `cost_type` or `token_type` (cost endpoint only) stay adjacent and are ranked as one unit.

  - `actor: BetaAnalyticsUserActor`

    The user this row's usage or cost is attributed to. Always a `user_actor`.

    - `BetaAnalyticsUserActor object`

      - `type: "user_actor"`

        Actor type. Always `"user_actor"`.

      - `deleted: boolean`

        True when the account has been deleted, or when the user is no longer a member of the organization or its associated organizations (for example, their membership was removed or they were deprovisioned via your identity provider). `email_address` and `name` follow the rules described on those fields. The `user_id` is still populated for reconciliation.

      - `email_address: string or null`

        The user's email address, including for most users who are no longer members of the organization or its associated organizations. Null when the account has been deleted and for system-minted service accounts, which have no person's mailbox behind them (check `name`). Can also be withheld (null) for a user who is no longer a member.

      - `name: string or null`

        The user's full name. Null when the user has not set a name. Returns `"Deleted User"` when the account itself has been deleted, or when the user is no longer a member of the organization or its associated organizations and the organization has chosen to hide the names of removed users. Otherwise, the name stays populated for removed users unless `email_address` is withheld, in which case the name is null too. Rows for system-minted service accounts show the service name (for example, `"Claude Security"`) or null.

      - `user_id: string`

        Tagged user ID.

  - `amount: string`

    Amount after discounts and before credits, as a decimal string in fractional cents (minor units).

  - `claude_tag_category: BetaAnalyticsClaudeTagCategory or null`

    Claude Tag (Claude in Slack) spend category: `engaged` (a person addressed Claude in a channel or thread), `proactive` (Claude responded without being addressed), `scheduled` (a scheduled routine ran), `monitoring` (Claude watched a channel it was asked to monitor), or `dm` (direct messages with Claude). Populated only when `claude_tag_category` is in `group_by[]`; null for usage that is not Claude Tag. New categories may be added over time.

    - `"dm"`

    - `"engaged"`

    - `"monitoring"`

    - `"proactive"`

    - `"scheduled"`

  - `claude_tag_user_id: string or null`

    Slack user ID (for example `U0123ABCDEF`), not claude.ai user ID, of the member the Claude Tag (Claude in Slack) usage is attributed to. Populated only when `claude_tag_user_id` is in `group_by[]`. Null for usage that is not Claude Tag and for Claude Tag usage that is not attributed to a single user (for example, `monitoring` usage and `proactive` usage that Claude initiated), so per-user rows can sum to less than the Claude Tag total. Grouping by this dimension cannot be combined with `group_by[]=rbac_group_id` or the `rbac_group_ids[]` filter.

  - `context_window: BetaAnalyticsContextWindow or null`

    Context-window pricing tier of the usage or cost. Null unless `context_window` is in `group_by[]`; it can also be null on grouped rows with no context-window tier, such as code execution.

    - `"0-200k"`

    - `"200k-1M"`

  - `cost_type: BetaAnalyticsCostType or null`

    Cost component this row covers. Null when the row holds the combined total (neither `cost_type` nor `token_type` is in `group_by[]`).

    - `"code_execution"`

    - `"tokens"`

    - `"web_search"`

  - `currency: string`

    Currency code for the cost amount. Currently always `"USD"`.

    default: USD

  - `ending_at: string or null`

    End of the row's UTC time bucket (exclusive), as an RFC 3339 timestamp; equal to `starting_at` plus one `bucket_width`. Null unless `bucket_width` is set.

    format: date-time

  - `inference_geo: "global" or "us" or null`

    Inference region of the usage or cost. Null unless `inference_geo` is in `group_by[]`; it can also be null on grouped rows where the region is not set (the rows that `inference_geos[]=not_available` matches).

    - `"global"`

    - `"us"`

  - `list_amount: string`

    List-price amount (pre-discount) in fractional cents.

  - `model: string or null`

    Model that produced the usage or cost, as a model name in the form the `models[]` filter accepts (for example, `claude-opus-5-5`). Null unless `model` is in `group_by[]`; it can also be null on grouped rows whose usage or cost is not attributed to a specific model, such as code execution or some flat fees.

  - `product: string or null`

    Product surface that produced the usage or cost. Null unless `product` is in `group_by[]`; it can also be null on grouped rows whose usage cannot be attributed to a known surface. Values include `chat`, `claude_code`, `cowork`, `office_agent`, `claude_in_chrome`, `claude_design`, `claude-tag`, `chat_cowork_unified`, `claude_meetings`, and `science`. Some unattributed usage is reported as `other`.

    `claude-tag` is Claude Tag, the Claude product in Slack.

    `chat_cowork_unified` is Chat and Cowork unified (Cowork's features inside claude.ai chat). Chat and Cowork usage by a member who has it turned on is reported under this value instead of `chat` or `cowork`. It is accepted as a filter only where Chat and Cowork unified is available.

    `claude_meetings` is work that Claude Meetings runs for the organization rather than for a user account. Some of that work is reported under `claude_code` instead, including work from before the organization's reports began to show `claude_meetings`. Other Claude Meetings usage, such as Claude using a member's connectors in a meeting, is reported as the member's own usage and not under `claude_meetings`.

    `science` is Claude Science. Use of the Claude Science plugin in chat and Cowork can be reported under `chat`, `cowork`, or `chat_cowork_unified` instead.

    `cc_security_autopatch` is work that Claude Security runs for the organization.

  - `rbac_group_id: string or null`

    RBAC group (team) the usage is attributed to, as a tagged `rbac_group_...` ID. The activity resources use the same form for this key, so a team has one ID across resources and the value can be passed back as an `rbac_group_ids[]` filter. Populated only when `rbac_group_id` is in `group_by[]`. Attribution uses any-membership semantics: a user in several groups contributes their full usage to each of those groups' rows, so the named-group rows overlap and their sum can exceed the organization total. A null value marks the single unassigned row: users in no group on that (UTC) day. For the true organization total, run the same query without `group_by[]`.

  - `requests: number or null`

    Number of API requests in this row's scope. Null when `group_by[]` includes `cost_type` or `token_type`, because the count has no per-component attribution; read it from the ungrouped response instead. For sandbox and code-execution events, this counts execution spans rather than HTTP requests (these rows have `product: null`).

  - `slack_channel_id: string or null`

    Slack channel the usage originated from. Populated only when `slack_channel_id` is in `group_by[]`; null for usage outside Slack, for some Claude Tag usage that has no channel recorded, and for usage recorded before channel attribution was enabled.

  - `speed: "fast" or "standard" or null`

    Inference speed mode of the usage or cost: `fast` or `standard`. Null unless `speed` is in `group_by[]`.

    - `"fast"`

    - `"standard"`

  - `starting_at: string or null`

    Start of the row's UTC time bucket (inclusive), as an RFC 3339 timestamp. Null unless `bucket_width` is set; without `bucket_width`, each row aggregates the whole requested range, with the requested `starting_at` and `ending_at` each rounded down to the hour.

    format: date-time

  - `token_type: BetaAnalyticsTokenType or null`

    Token type when `cost_type` is `tokens`; null otherwise.

    - `"cache_creation.ephemeral_1h_input_tokens"`

    - `"cache_creation.ephemeral_5m_input_tokens"`

    - `"cache_read_input_tokens"`

    - `"output_tokens"`

    - `"uncached_input_tokens"`

- `data_refreshed_at: string or null`

  RFC 3339 timestamp of the export this response was served from. Null when no export yet covers any part of the requested range, in which case `data` is empty. Data beyond this watermark is incomplete; for stable results, set `ending_at` to this value or earlier. Data is typically refreshed every 4 hours. Values can be revised as late events arrive and reconciliation runs, until about 7 days after the end of the calendar month the usage falls in; for example, values for October 1 can change until about November 7.

  format: date-time

- `has_more: boolean`

  Whether another page is available. When true, pass `next_page` as the `page` parameter to fetch it.

- `next_page: string or null`

  Opaque cursor for the next page, or null when `has_more` is false. Pass it as the `page` parameter, keeping the other parameters unchanged. A cursor can expire after the underlying data refreshes; the request then returns HTTP 410 and pagination must restart from the first page.

- `organization_id: string`

  ID of the organization.
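
The `next_page` cursor and the HTTP 410 restart rule can be sketched as a loop that saves each page to disk. `fetch_all_pages`, the `page_N.json` file names, and the cap of three restarts are hypothetical choices. The `sed` extraction assumes the cursor contains no double quotes; a JSON parser is more robust.

```bash
# Hypothetical helper. Usage: fetch_all_pages OUT_DIR [CURL_DATA_ARGS...]
# Writes OUT_DIR/page_N.json for each page and prints the page count.
fetch_all_pages() {
  local out_dir=$1
  shift
  local url=https://api.anthropic.com/v1/organizations/analytics/user_cost_report
  local cursor="" n=0 restarts=0 status
  local -a args
  mkdir -p "$out_dir"

  while :; do
    # Keep the caller's parameters unchanged; only add the cursor.
    args=("$@")
    if [[ -n $cursor ]]; then args+=(--data-urlencode "page=$cursor"); fi

    status=$(curl -sS -G "$url" \
      -H 'anthropic-version: 2026-10-21' \
      -H "Authorization: Bearer $ANTHROPIC_API_KEY" \
      -o "$out_dir/page_$n.json" -w '%{http_code}' "${args[@]}") || return 1

    case $status in
      200) ;;
      410)
        # Cursor expired: discard saved pages and restart from the first page.
        restarts=$(( restarts + 1 ))
        if (( restarts > 3 )); then  # assumed cap on restarts
          echo "cursor kept expiring" >&2; return 1
        fi
        rm -f "$out_dir"/page_*.json
        cursor="" n=0
        continue ;;
      *) echo "request failed with HTTP $status" >&2; return 1 ;;
    esac

    # next_page is null on the last page, so the match is empty there.
    cursor=$(sed -n 's/.*"next_page": *"\([^"]*\)".*/\1/p' "$out_dir/page_$n.json")
    n=$(( n + 1 ))
    if [[ -z $cursor ]]; then break; fi
  done
  echo "$n"
}
```

For example, `fetch_all_pages ./pages -d 'starting_at=2026-09-01T00:00:00Z' -d 'limit=1000'`. Discarding earlier pages on a 410 avoids mixing rows from two different data refreshes.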
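
The any-membership rule for `rbac_group_id` is easiest to see with numbers. In this sketch, the users, group IDs, amounts, and the `sum_amounts` helper are all hypothetical, and rows are shown as tab-separated values rather than JSON. One user belongs to two groups, so summing the grouped rows counts that user's cost twice.

```bash
# Hypothetical helper: sum the last tab-separated column (amount, in cents).
sum_amounts() {
  LC_ALL=C awk -F'\t' '{ total += $NF } END { printf "%.6f\n", total }'
}

# Hypothetical rows with group_by[]=rbac_group_id: user, group, amount.
# user_a is in two groups, so the full amount appears under each group.
grouped=$(printf '%s\t%s\t%s\n' \
  user_a rbac_group_one 1000.000000 \
  user_a rbac_group_two 1000.000000 \
  user_b null            500.000000 | sum_amounts)

# The same hypothetical usage without group_by[]: one row per user.
ungrouped=$(printf '%s\t%s\n' \
  user_a 1000.000000 \
  user_b  500.000000 | sum_amounts)

echo "$grouped"    # prints: 2500.000000
echo "$ungrouped"  # prints: 1500.000000
```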
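
The two freshness rules on `data_refreshed_at` (cap `ending_at` at the watermark, and expect revisions until about 7 days after month end) can be sketched as follows. Both functions are hypothetical helpers that assume GNU `date`, and the revision date is an approximation, not a guarantee.

```bash
# Hypothetical helpers; assumes GNU date (the -d option and %N).

# Print the earlier of the desired ending_at and data_refreshed_at.
stable_ending_at() {
  local wanted=$1 watermark=$2
  # %s%N compares at nanosecond precision, so fractional seconds count.
  if (( $(date -u -d "$wanted" +%s%N) > $(date -u -d "$watermark" +%s%N) )); then
    echo "$watermark"
  else
    echo "$wanted"
  fi
}

# Approximate last date on which values for a usage date may be revised:
# the last day of the month plus 7 days, i.e. the 7th of the next month.
revisable_until() {
  local month_start
  month_start=$(date -u -d "$1" +%Y-%m-01) || return 1
  date -u -d "$month_start +1 month +6 days" +%F
}

stable_ending_at 2026-09-20T00:00:00Z 2026-09-19T20:00:00Z  # prints: 2026-09-19T20:00:00Z
revisable_until 2026-10-01                                  # prints: 2026-11-07
```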

#### Example

```bash
curl -G https://api.anthropic.com/v1/organizations/analytics/user_cost_report \
    -H 'anthropic-version: 2026-10-21' \
    -H "Authorization: Bearer $ANTHROPIC_API_KEY" \
    -d 'starting_at=2026-09-01T00:00:00Z'
```
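
A sketch of a request that uses time buckets and array parameters, assuming array values are sent by repeating the `name[]` key once per value. The function name `daily_cost_by_model` and the chosen filter values are illustrative.

```bash
# Hypothetical helper. Usage: daily_cost_by_model STARTING_AT ENDING_AT
# ending_at is passed because it is required when bucket_width is set.
daily_cost_by_model() {
  # Assumption: repeating a name[] key supplies multiple array values.
  curl -sS -G https://api.anthropic.com/v1/organizations/analytics/user_cost_report \
    -H 'anthropic-version: 2026-10-21' \
    -H "Authorization: Bearer $ANTHROPIC_API_KEY" \
    --data-urlencode "starting_at=$1" \
    --data-urlencode "ending_at=$2" \
    -d 'bucket_width=1d' \
    -d 'group_by[]=model' \
    -d 'products[]=chat' \
    -d 'products[]=claude_code' \
    -d 'limit=100'
}
```

For example, `daily_cost_by_model 2026-09-01T00:00:00Z 2026-09-08T00:00:00Z`. The timestamps use `--data-urlencode` so that an offset such as `+02:00` is percent-encoded instead of being read as a space.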

##### Response (200)

```json
{
  "data": [
    {
      "actor": {
        "deleted": true,
        "email_address": "jane@example.com",
        "name": "Jane Smith",
        "type": "user_actor",
        "user_id": "user_01AbCdEfGhIjKlMnOpQrSt"
      },
      "amount": "41280.000000",
      "claude_tag_category": "dm",
      "claude_tag_user_id": "U0123ABCDEF",
      "context_window": "0-200k",
      "cost_type": "code_execution",
      "currency": "USD",
      "ending_at": "2019-12-27T18:11:19.117Z",
      "inference_geo": "global",
      "list_amount": "51600.000000",
      "model": "claude-opus-5-5",
      "product": "chat",
      "rbac_group_id": "rbac_group_012rppKaSVsmTo6NqRDXQXNF",
      "requests": 128,
      "slack_channel_id": "C0123ABCDEF",
      "speed": "fast",
      "starting_at": "2019-12-27T18:11:19.117Z",
      "token_type": "cache_creation.ephemeral_1h_input_tokens"
    }
  ],
  "data_refreshed_at": "2019-12-27T18:11:19.117Z",
  "has_more": true,
  "next_page": "next_page",
  "organization_id": "org_013FP9SaFPBg7Kw7fetjn6cF"
}
```
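
`amount` and `list_amount` are in cents, not dollars. This minimal sketch converts the values from the sample response and derives the effective discount. `summarize_cost` is a hypothetical helper, and `awk` uses floating-point arithmetic, so prefer a decimal type for billing reconciliation.

```bash
# Hypothetical helper. Usage: summarize_cost AMOUNT LIST_AMOUNT (both in cents)
summarize_cost() {
  LC_ALL=C awk -v amount="$1" -v list="$2" 'BEGIN {
    # Guard against division by zero when there is no list-price cost.
    discount = (list > 0) ? (1 - amount / list) * 100 : 0
    printf "amount=%.2f USD list=%.2f USD discount=%.1f%%\n", amount / 100, list / 100, discount
  }'
}

summarize_cost 41280.000000 51600.000000
# prints: amount=412.80 USD list=516.00 USD discount=20.0%
```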