---
title: API Keys
url: https://platform.claude.com/docs/en/api/beta/organization/api_keys
---

# API Keys

## List API Keys

**GET** `/v1/organizations/api_keys`

List the API keys in your organization, one page at a time.

### Query parameters

- `after_id: optional string`

  ID of the object to use as a cursor for pagination. When provided, returns the page of results immediately after this object.

- `before_id: optional string`

  ID of the object to use as a cursor for pagination. When provided, returns the page of results immediately before this object.

- `created_by_user_id: optional string`

  Filter by the ID of the User who created the API key.

- `"key_types[]": optional array of BetaAPIKeyType`

  Filter by type of API key. Admin API keys are listed only if you include `"legacy_admin"` in this filter.

  - `"legacy_admin"`

  - `"legacy_workspace"`

  - `"service_account"`

  - `"user"`

- `limit: optional number`

  Number of items to return per page.

  Defaults to `20`. Ranges from `1` to `1000`.

  default: 20, minimum: 1, maximum: 1000

- `"principal_ids[]": optional array of string`

  Filter by the ID of the user or service account that the API key acts as.
  An empty value matches the API keys that act as neither.

- `status: optional "active" or "archived" or "expired" or "inactive"`

  Filter by API key status.

  - `"active"`

  - `"archived"`

  - `"expired"`

  - `"inactive"`

- `workspace_id: optional string`

  Filter by Workspace ID.
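
A minimal sketch of combining these filters, assuming that an array parameter such as `key_types[]` is sent by repeating its name once per value. The function name `list_active_keys` is hypothetical.

```bash
# Hypothetical helper: list active user keys and active Admin API keys.
# Assumption: array filters repeat the parameter name once per value.
list_active_keys() {
  # -G sends the --data-urlencode pairs as a GET query string.
  curl -sS -G https://api.anthropic.com/v1/organizations/api_keys \
    --data-urlencode 'status=active' \
    --data-urlencode 'key_types[]=user' \
    --data-urlencode 'key_types[]=legacy_admin' \
    --data-urlencode 'limit=100' \
    -H 'anthropic-version: 2026-10-21' \
    -H "Authorization: Bearer $ANTHROPIC_API_KEY"
}
```

The single quotes keep the shell from treating the brackets as a filename pattern.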

### Headers

- `"anthropic-version": optional string`

  The version of the Claude API you want to use.

  Read more about [versioning and our version history](https://platform.claude.com/docs/en/api/versioning?sdk=http).

### Returns

- `data: array of BetaAPIKey`

  - `type: "api_key"`

    Object type.

    For API Keys, this is always `"api_key"`.

    default: api_key

  - `id: string`

    ID of the API key.

  - `created_at: string`

    RFC 3339 datetime string indicating when the API Key was created.

    format: date-time

  - `created_by: BetaAPIKeyCreatedBy or null`

    The ID and type of the actor that created the API key, or `null` when the
    creator is not recorded (legacy, workload-identity-federated, or
    system-created keys).

    - `type: "service_account" or "user"`

      Type of the actor that created the object.

      - `"service_account"`

      - `"user"`

    - `id: string`

      ID of the actor that created the object.

  - `expires_at: string or null`

    RFC 3339 datetime string indicating when the API Key expires, or `null` if it never expires.

    format: date-time

  - `key_type: BetaAPIKeyType`

    Type of the API key.

    - `"user"` or `"service_account"`: acts as the user or service account in `principal`.
    - `"legacy_workspace"`: has a Workspace and no `principal`.
    - `"legacy_admin"`: an Admin API key, which has no Workspace and no `principal`.

    The type itself carries no additional data: `principal` and `scope` hold the details.

    - `"legacy_admin"`

    - `"legacy_workspace"`

    - `"service_account"`

    - `"user"`

  - `name: string`

    Name of the API key.

  - `partial_key_hint: string or null`

    Partially redacted hint for the API key.

  - `principal: BetaAPIKeyUserActor or BetaAPIKeyServiceAccountActor or null`

    The principal the API key acts as (a User or a Service Account), or `null` if the API key is not bound to a principal.

    - `BetaAPIKeyUserActor object`

      - `type: "user_actor"`

        Principal type. Always `"user_actor"` for a User.

        default: user_actor

      - `user_id: string`

        ID of the User the API key acts as.

    - `BetaAPIKeyServiceAccountActor object`

      - `type: "service_account_actor"`

        Principal type. Always `"service_account_actor"` for a Service Account.

        default: service_account_actor

      - `service_account_id: string`

        ID of the Service Account the API key acts as.

  - `scope: BetaAPIKeyOrganizationScope or BetaAPIKeyWorkspaceScope`

    Where the API key belongs: its Workspace (`{"type": "workspace", "workspace_id": "wrkspc_..."}`, with the Workspace's real ID even when it is the organization's default Workspace), or the organization (`{"type": "organization"}`) for an Admin API key or a principal-bound API key that has no Workspace.

    - `BetaAPIKeyOrganizationScope object`

      - `type: "organization"`

        Scope type. Always `"organization"`: the API key has no Workspace. Only a principal-bound API key or an Admin API key can have this scope.

        default: organization

    - `BetaAPIKeyWorkspaceScope object`

      - `type: "workspace"`

        Scope type. Always `"workspace"`: the API key belongs to one Workspace.

        default: workspace

      - `workspace_id: string`

        ID of the Workspace the API key belongs to, including when it is the organization's default Workspace.

  - `status: "active" or "archived" or "expired" or "inactive"`

    Status of the API key.

    - `"active"`

    - `"archived"`

    - `"expired"`

    - `"inactive"`

- `first_id: string or null`

  First ID in the `data` list. Can be used as the `before_id` for the previous page.

- `has_more: boolean`

  Indicates whether there are more results in the requested page direction.

- `last_id: string or null`

  Last ID in the `data` list. Can be used as the `after_id` for the next page.
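
The cursor fields can drive a forward pagination loop: pass `last_id` as `after_id` until `has_more` is `false`. The sketch below is one way to do this; `list_all_keys` is a hypothetical name, and the text matching assumes that `has_more` and `last_id` each appear once per response.

```bash
# Hypothetical helper: print every page of API keys, one response after another.
list_all_keys() {
  local after_id='' page
  while :; do
    # after_id is sent only once a cursor is known; -f fails on HTTP errors.
    page=$(curl -sS -f -G https://api.anthropic.com/v1/organizations/api_keys \
      --data-urlencode 'limit=1000' \
      ${after_id:+--data-urlencode "after_id=$after_id"} \
      -H 'anthropic-version: 2026-10-21' \
      -H "Authorization: Bearer $ANTHROPIC_API_KEY") || return 1
    printf '%s\n' "$page"

    # Assumption: has_more and last_id each appear once in the response.
    case $page in
      *'"has_more": true'* | *'"has_more":true'*) ;;
      *) break ;;
    esac
    after_id=$(printf '%s\n' "$page" | sed -n 's/.*"last_id": *"\([^"]*\)".*/\1/p')
    [ -n "$after_id" ] || break # stop if last_id is null
  done
}
```

To page backward, send `first_id` as `before_id` instead. A JSON parser such as `jq` is sturdier than `sed` for production use.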

### Example

```bash
curl https://api.anthropic.com/v1/organizations/api_keys \
    -H 'anthropic-version: 2026-10-21' \
    -H "Authorization: Bearer $ANTHROPIC_API_KEY"
```

#### Response (200)

```json
{
  "data": [
    {
      "id": "apikey_01BcDeFgHjKmNpQrStUvWxYz",
      "created_at": "2024-10-30T23:58:27.427722Z",
      "created_by": {
        "id": "user_01WxYzAbCdEfGhJkMnPqRsTu",
        "type": "user"
      },
      "expires_at": "2024-10-30T23:58:27.427722Z",
      "key_type": "user",
      "name": "Developer Key",
      "partial_key_hint": "sk-ant-api03-R2D...igAA",
      "principal": {
        "type": "user_actor",
        "user_id": "user_01WxYzAbCdEfGhJkMnPqRsTu"
      },
      "scope": {
        "type": "workspace",
        "workspace_id": "wrkspc_01AbCdEfGhJkLmNpQrStUvWx"
      },
      "status": "active",
      "type": "api_key"
    }
  ],
  "first_id": "first_id",
  "has_more": true,
  "last_id": "last_id"
}
```

## Retrieve API Key (Admin API)

**GET** `/v1/organizations/api_keys/{api_key_id}`

Retrieve information about a single API key in your organization, looked up by its ID. This Admin API endpoint requires an Admin API key, is intended for programmatic key management, and never returns the key's secret value. To view or create your own API keys, go to [API keys](https://platform.claude.com/keys/api-keys) in the Claude Console.

### Path parameters

- `api_key_id: string`

  ID of the API key.

### Headers

- `"anthropic-version": optional string`

  The version of the Claude API you want to use.

  Read more about [versioning and our version history](https://platform.claude.com/docs/en/api/versioning?sdk=http).

### Returns

- `BetaAPIKey object`

  - `type: "api_key"`

    Object type.

    For API Keys, this is always `"api_key"`.

    default: api_key

  - `id: string`

    ID of the API key.

  - `created_at: string`

    RFC 3339 datetime string indicating when the API Key was created.

    format: date-time

  - `created_by: BetaAPIKeyCreatedBy or null`

    The ID and type of the actor that created the API key, or `null` when the
    creator is not recorded (legacy, workload-identity-federated, or
    system-created keys).

    - `type: "service_account" or "user"`

      Type of the actor that created the object.

      - `"service_account"`

      - `"user"`

    - `id: string`

      ID of the actor that created the object.

  - `expires_at: string or null`

    RFC 3339 datetime string indicating when the API Key expires, or `null` if it never expires.

    format: date-time

  - `key_type: BetaAPIKeyType`

    Type of the API key.

    - `"user"` or `"service_account"`: acts as the user or service account in `principal`.
    - `"legacy_workspace"`: has a Workspace and no `principal`.
    - `"legacy_admin"`: an Admin API key, which has no Workspace and no `principal`.

    The type itself carries no additional data: `principal` and `scope` hold the details.

    - `"legacy_admin"`

    - `"legacy_workspace"`

    - `"service_account"`

    - `"user"`

  - `name: string`

    Name of the API key.

  - `partial_key_hint: string or null`

    Partially redacted hint for the API key.

  - `principal: BetaAPIKeyUserActor or BetaAPIKeyServiceAccountActor or null`

    The principal the API key acts as (a User or a Service Account), or `null` if the API key is not bound to a principal.

    - `BetaAPIKeyUserActor object`

      - `type: "user_actor"`

        Principal type. Always `"user_actor"` for a User.

        default: user_actor

      - `user_id: string`

        ID of the User the API key acts as.

    - `BetaAPIKeyServiceAccountActor object`

      - `type: "service_account_actor"`

        Principal type. Always `"service_account_actor"` for a Service Account.

        default: service_account_actor

      - `service_account_id: string`

        ID of the Service Account the API key acts as.

  - `scope: BetaAPIKeyOrganizationScope or BetaAPIKeyWorkspaceScope`

    Where the API key belongs: its Workspace (`{"type": "workspace", "workspace_id": "wrkspc_..."}`, with the Workspace's real ID even when it is the organization's default Workspace), or the organization (`{"type": "organization"}`) for an Admin API key or a principal-bound API key that has no Workspace.

    - `BetaAPIKeyOrganizationScope object`

      - `type: "organization"`

        Scope type. Always `"organization"`: the API key has no Workspace. Only a principal-bound API key or an Admin API key can have this scope.

        default: organization

    - `BetaAPIKeyWorkspaceScope object`

      - `type: "workspace"`

        Scope type. Always `"workspace"`: the API key belongs to one Workspace.

        default: workspace

      - `workspace_id: string`

        ID of the Workspace the API key belongs to, including when it is the organization's default Workspace.

  - `status: "active" or "archived" or "expired" or "inactive"`

    Status of the API key.

    - `"active"`

    - `"archived"`

    - `"expired"`

    - `"inactive"`

### Example

```bash
curl https://api.anthropic.com/v1/organizations/api_keys/$API_KEY_ID \
    -H 'anthropic-version: 2026-10-21' \
    -H "Authorization: Bearer $ANTHROPIC_API_KEY"
```

#### Response (200)

```json
{
  "id": "apikey_01BcDeFgHjKmNpQrStUvWxYz",
  "created_at": "2024-10-30T23:58:27.427722Z",
  "created_by": {
    "id": "user_01WxYzAbCdEfGhJkMnPqRsTu",
    "type": "user"
  },
  "expires_at": "2024-10-30T23:58:27.427722Z",
  "key_type": "user",
  "name": "Developer Key",
  "partial_key_hint": "sk-ant-api03-R2D...igAA",
  "principal": {
    "type": "user_actor",
    "user_id": "user_01WxYzAbCdEfGhJkMnPqRsTu"
  },
  "scope": {
    "type": "workspace",
    "workspace_id": "wrkspc_01AbCdEfGhJkLmNpQrStUvWx"
  },
  "status": "active",
  "type": "api_key"
}
```
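
Because `principal` and `scope` are unions, a script has to handle each variant. A minimal sketch that summarizes who a key acts as and where it belongs; `json_field` and `describe_key` are hypothetical helpers, and the text matching assumes each field name read here appears at most once in the response.

```bash
# Hypothetical helper: print the string value of field $1 in JSON text $2.
# Assumption: the field name appears at most once; prints nothing if absent or null.
json_field() {
  printf '%s\n' "$2" | sed -n "s/.*\"$1\": *\"\([^\"]*\)\".*/\1/p"
}

# Hypothetical helper: fetch API key $1 and print a one-line summary.
describe_key() {
  local body user_id service_account_id workspace_id
  body=$(curl -sS -f "https://api.anthropic.com/v1/organizations/api_keys/$1" \
    -H 'anthropic-version: 2026-10-21' \
    -H "Authorization: Bearer $ANTHROPIC_API_KEY") || return 1

  user_id=$(json_field user_id "$body")
  service_account_id=$(json_field service_account_id "$body")
  workspace_id=$(json_field workspace_id "$body")

  # No principal ID means principal is null; no workspace_id means organization scope.
  printf 'status=%s key_type=%s principal=%s scope=%s\n' \
    "$(json_field status "$body")" \
    "$(json_field key_type "$body")" \
    "${user_id:-${service_account_id:-none}}" \
    "${workspace_id:-organization}"
}
```

Call it as `describe_key "$API_KEY_ID"`.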

## Update API Key

**POST** `/v1/organizations/api_keys/{api_key_id}`

Update the name or status of an API key.

### Path parameters

- `api_key_id: string`

  ID of the API key.

### Headers

- `"anthropic-version": optional string`

  The version of the Claude API you want to use.

  Read more about [versioning and our version history](https://platform.claude.com/docs/en/api/versioning?sdk=http).

### Body parameters

- `name: optional string or null`

  New name for the API key.

  minLength: 1, maxLength: 500

- `status: optional "active" or "archived" or "inactive" or null`

  New status for the API key.

  - `"active"`

  - `"archived"`

  - `"inactive"`
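
The request body accepts three statuses, while responses can also report `"expired"`. A minimal sketch that checks the value before sending it; `set_key_status` is a hypothetical name.

```bash
# Hypothetical helper: set the status of API key $1 to $2.
set_key_status() {
  # Only these three values are accepted in the request body.
  case $2 in
    active | archived | inactive) ;;
    *)
      echo "unsupported status: $2" >&2
      return 2
      ;;
  esac

  # -d makes this a POST.
  curl -sS "https://api.anthropic.com/v1/organizations/api_keys/$1" \
    -H 'Content-Type: application/json' \
    -H 'anthropic-version: 2026-10-21' \
    -H "Authorization: Bearer $ANTHROPIC_API_KEY" \
    -d "{\"status\": \"$2\"}"
}
```

For example, `set_key_status "$API_KEY_ID" inactive` sends `{"status": "inactive"}`.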

### Returns

- `BetaAPIKey object`

  - `type: "api_key"`

    Object type.

    For API Keys, this is always `"api_key"`.

    default: api_key

  - `id: string`

    ID of the API key.

  - `created_at: string`

    RFC 3339 datetime string indicating when the API Key was created.

    format: date-time

  - `created_by: BetaAPIKeyCreatedBy or null`

    The ID and type of the actor that created the API key, or `null` when the
    creator is not recorded (legacy, workload-identity-federated, or
    system-created keys).

    - `type: "service_account" or "user"`

      Type of the actor that created the object.

      - `"service_account"`

      - `"user"`

    - `id: string`

      ID of the actor that created the object.

  - `expires_at: string or null`

    RFC 3339 datetime string indicating when the API Key expires, or `null` if it never expires.

    format: date-time

  - `key_type: BetaAPIKeyType`

    Type of the API key.

    - `"user"` or `"service_account"`: acts as the user or service account in `principal`.
    - `"legacy_workspace"`: has a Workspace and no `principal`.
    - `"legacy_admin"`: an Admin API key, which has no Workspace and no `principal`.

    The type itself carries no additional data: `principal` and `scope` hold the details.

    - `"legacy_admin"`

    - `"legacy_workspace"`

    - `"service_account"`

    - `"user"`

  - `name: string`

    Name of the API key.

  - `partial_key_hint: string or null`

    Partially redacted hint for the API key.

  - `principal: BetaAPIKeyUserActor or BetaAPIKeyServiceAccountActor or null`

    The principal the API key acts as (a User or a Service Account), or `null` if the API key is not bound to a principal.

    - `BetaAPIKeyUserActor object`

      - `type: "user_actor"`

        Principal type. Always `"user_actor"` for a User.

        default: user_actor

      - `user_id: string`

        ID of the User the API key acts as.

    - `BetaAPIKeyServiceAccountActor object`

      - `type: "service_account_actor"`

        Principal type. Always `"service_account_actor"` for a Service Account.

        default: service_account_actor

      - `service_account_id: string`

        ID of the Service Account the API key acts as.

  - `scope: BetaAPIKeyOrganizationScope or BetaAPIKeyWorkspaceScope`

    Where the API key belongs: its Workspace (`{"type": "workspace", "workspace_id": "wrkspc_..."}`, with the Workspace's real ID even when it is the organization's default Workspace), or the organization (`{"type": "organization"}`) for an Admin API key or a principal-bound API key that has no Workspace.

    - `BetaAPIKeyOrganizationScope object`

      - `type: "organization"`

        Scope type. Always `"organization"`: the API key has no Workspace. Only a principal-bound API key or an Admin API key can have this scope.

        default: organization

    - `BetaAPIKeyWorkspaceScope object`

      - `type: "workspace"`

        Scope type. Always `"workspace"`: the API key belongs to one Workspace.

        default: workspace

      - `workspace_id: string`

        ID of the Workspace the API key belongs to, including when it is the organization's default Workspace.

  - `status: "active" or "archived" or "expired" or "inactive"`

    Status of the API key.

    - `"active"`

    - `"archived"`

    - `"expired"`

    - `"inactive"`

### Errors

Any method can also return the general [HTTP errors](https://platform.claude.com/docs/en/api/errors?sdk=http).

Each code below is the value of `error.details.error_code` in the response body.

- `org_api_key_limit_exceeded` (HTTP status 400)

  The organization has reached its limit of active API keys.

- `workspace_api_key_limit_exceeded` (HTTP status 400)

  The workspace has reached its limit of active API keys.

- `api_key_requester_unconfirmed` (HTTP status 403)

  The API could not confirm that this request came from your organization, so it refused a change to an API key.

  - If you were updating an API key, the key did not change.
  - If you were archiving a service account, it is archived, but some of its API keys are not.
  - If you were removing a user, they are still a member, but they may be signed out and some of their API keys may be turned off.

  It is safe to send the same request again. If the error continues, contact Anthropic support and give them the `request_id` from this response.

- `sandbox_egress_restricted` (HTTP status 403)

  The request came from a Claude sandbox with restricted network access, and such a sandbox is not allowed to make this request. Send it from outside the sandbox, or from a sandbox with unrestricted network access.
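
Of these codes, `api_key_requester_unconfirmed` is the one described as safe to resend as is. A sketch of branching on `error.details.error_code`; the name `update_key_with_retry`, the three attempts, and the delays are assumptions, not API requirements.

```bash
# Hypothetical helper: POST JSON body $2 to API key $1, retrying one error code.
update_key_with_retry() {
  local attempt response http_status body error_code
  # Assumption: three attempts with a growing delay is enough.
  for attempt in 1 2 3; do
    # -w appends the HTTP status on its own final line.
    response=$(curl -sS -w '\n%{http_code}' \
      "https://api.anthropic.com/v1/organizations/api_keys/$1" \
      -H 'Content-Type: application/json' \
      -H 'anthropic-version: 2026-10-21' \
      -H "Authorization: Bearer $ANTHROPIC_API_KEY" \
      -d "$2") || return 1
    http_status=$(printf '%s\n' "$response" | tail -n 1)
    body=$(printf '%s\n' "$response" | sed '$d')

    if [ "$http_status" = 200 ]; then
      printf '%s\n' "$body"
      return 0
    fi

    # Retry only the code that is safe to resend; give up on anything else.
    error_code=$(printf '%s\n' "$body" | sed -n 's/.*"error_code": *"\([^"]*\)".*/\1/p')
    [ "$error_code" = api_key_requester_unconfirmed ] || break
    sleep "$attempt"
  done

  # Print the last error body so its request_id can be passed to support.
  printf '%s\n' "$body" >&2
  return 1
}
```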

### Example

```bash
curl https://api.anthropic.com/v1/organizations/api_keys/$API_KEY_ID \
    -H 'Content-Type: application/json' \
    -H 'anthropic-version: 2026-10-21' \
    -H "Authorization: Bearer $ANTHROPIC_API_KEY" \
    -d '{}'
```

#### Response (200)

```json
{
  "id": "apikey_01BcDeFgHjKmNpQrStUvWxYz",
  "created_at": "2024-10-30T23:58:27.427722Z",
  "created_by": {
    "id": "user_01WxYzAbCdEfGhJkMnPqRsTu",
    "type": "user"
  },
  "expires_at": "2024-10-30T23:58:27.427722Z",
  "key_type": "user",
  "name": "Developer Key",
  "partial_key_hint": "sk-ant-api03-R2D...igAA",
  "principal": {
    "type": "user_actor",
    "user_id": "user_01WxYzAbCdEfGhJkMnPqRsTu"
  },
  "scope": {
    "type": "workspace",
    "workspace_id": "wrkspc_01AbCdEfGhJkLmNpQrStUvWx"
  },
  "status": "active",
  "type": "api_key"
}
```

## Enable API Key

**POST** `/v1/organizations/api_keys/{api_key_id}/enable`

Turn a disabled API key back on.

Its `status` becomes `active`. An archived or expired API key can't be turned back
on, and a disabled Admin API key can be turned back on only in the Console.
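
These rules can be checked before calling the endpoint. A minimal sketch that retrieves the key first; `enable_if_inactive` is a hypothetical name, and the text matching assumes that `status` and `key_type` each appear once in the response.

```bash
# Hypothetical helper: enable API key $1 only when the rules allow it.
enable_if_inactive() {
  local url="https://api.anthropic.com/v1/organizations/api_keys/$1"
  local key key_status key_type
  key=$(curl -sS -f "$url" \
    -H 'anthropic-version: 2026-10-21' \
    -H "Authorization: Bearer $ANTHROPIC_API_KEY") || return 1

  # Assumption: status and key_type each appear once in the response.
  key_status=$(printf '%s\n' "$key" | sed -n 's/.*"status": *"\([^"]*\)".*/\1/p')
  key_type=$(printf '%s\n' "$key" | sed -n 's/.*"key_type": *"\([^"]*\)".*/\1/p')

  # Skips active keys as well as archived and expired ones.
  if [ "$key_status" != inactive ]; then
    echo "not enabling $1: status is $key_status" >&2
    return 1
  fi
  if [ "$key_type" = legacy_admin ]; then
    echo "not enabling $1: Admin API keys are turned back on in the Console" >&2
    return 1
  fi

  curl -sS -f "$url/enable" \
    -X POST \
    -H 'Content-Length: 0' \
    -H 'anthropic-version: 2026-10-21' \
    -H "Authorization: Bearer $ANTHROPIC_API_KEY"
}
```

The key can still change between the two requests, so treat the check as a convenience rather than a guarantee.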

### Path parameters

- `api_key_id: string`

  ID of the API key.

### Headers

- `"anthropic-version": optional string`

  The version of the Claude API you want to use.

  Read more about [versioning and our version history](https://platform.claude.com/docs/en/api/versioning?sdk=http).

### Returns

- `BetaAPIKey object`

  - `type: "api_key"`

    Object type.

    For API Keys, this is always `"api_key"`.

    default: api_key

  - `id: string`

    ID of the API key.

  - `created_at: string`

    RFC 3339 datetime string indicating when the API Key was created.

    format: date-time

  - `created_by: BetaAPIKeyCreatedBy or null`

    The ID and type of the actor that created the API key, or `null` when the
    creator is not recorded (legacy, workload-identity-federated, or
    system-created keys).

    - `type: "service_account" or "user"`

      Type of the actor that created the object.

      - `"service_account"`

      - `"user"`

    - `id: string`

      ID of the actor that created the object.

  - `expires_at: string or null`

    RFC 3339 datetime string indicating when the API Key expires, or `null` if it never expires.

    format: date-time

  - `key_type: BetaAPIKeyType`

    Type of the API key.

    - `"user"` or `"service_account"`: acts as the user or service account in `principal`.
    - `"legacy_workspace"`: has a Workspace and no `principal`.
    - `"legacy_admin"`: an Admin API key, which has no Workspace and no `principal`.

    No type will ever need more data, because `principal` and `scope` hold it.

    - `"legacy_admin"`

    - `"legacy_workspace"`

    - `"service_account"`

    - `"user"`

  - `name: string`

    Name of the API key.

  - `partial_key_hint: string or null`

    Partially redacted hint for the API key.

  - `principal: BetaAPIKeyUserActor or BetaAPIKeyServiceAccountActor or null`

    The principal the API key acts as (a User or a Service Account), or `null` if the API key is not bound to a principal.

    - `BetaAPIKeyUserActor object`

      - `type: "user_actor"`

        Principal type. Always `"user_actor"` for a User.

        default: user_actor

      - `user_id: string`

        ID of the User the API key acts as.

    - `BetaAPIKeyServiceAccountActor object`

      - `type: "service_account_actor"`

        Principal type. Always `"service_account_actor"` for a Service Account.

        default: service_account_actor

      - `service_account_id: string`

        ID of the Service Account the API key acts as.

  - `scope: BetaAPIKeyOrganizationScope or BetaAPIKeyWorkspaceScope`

    Where the API key belongs: its Workspace (`{"type": "workspace", "workspace_id": "wrkspc_..."}`, with the Workspace's real ID even when it is the organization's default Workspace), or the organization (`{"type": "organization"}`) for an Admin API key or a principal-bound API key that has no Workspace.

    - `BetaAPIKeyOrganizationScope object`

      - `type: "organization"`

        Scope type. Always `"organization"`: the API key has no Workspace. Only a principal-bound API key or an Admin API key can have this scope.

        default: organization

    - `BetaAPIKeyWorkspaceScope object`

      - `type: "workspace"`

        Scope type. Always `"workspace"`: the API key belongs to one Workspace.

        default: workspace

      - `workspace_id: string`

        ID of the Workspace the API key belongs to, including when it is the organization's default Workspace.

  - `status: "active" or "archived" or "expired" or "inactive"`

    Status of the API key.

    - `"active"`

    - `"archived"`

    - `"expired"`

    - `"inactive"`

### Errors

Any method can also return the general [HTTP errors](https://platform.claude.com/docs/en/api/errors?sdk=http).

Each code below is the value of `error.details.error_code` in the response body.

- `org_api_key_limit_exceeded` (HTTP status 400)

  The organization has reached its limit of active API keys.

- `workspace_api_key_limit_exceeded` (HTTP status 400)

  The workspace has reached its limit of active API keys.

- `api_key_requester_unconfirmed` (HTTP status 403)

  The API could not confirm that this request came from your organization, so it refused a change to an API key.

  - If you were updating an API key, the key did not change.
  - If you were archiving a service account, it is archived, but some of its API keys are not.
  - If you were removing a user, they are still a member, but they may be signed out and some of their API keys may be turned off.

  It is safe to send the same request again. If the error continues, contact Anthropic support and give them the `request_id` from this response.

- `sandbox_egress_restricted` (HTTP status 403)

  The request came from a Claude sandbox with restricted network access, and such a sandbox is not allowed to make this request. Send it from outside the sandbox, or from a sandbox with unrestricted network access.

### Example

```bash
curl https://api.anthropic.com/v1/organizations/api_keys/$API_KEY_ID/enable \
    -X POST \
    -H 'Content-Length: 0' \
    -H 'anthropic-version: 2026-10-21' \
    -H "Authorization: Bearer $ANTHROPIC_API_KEY"
```

#### Response (200)

```json
{
  "id": "apikey_01BcDeFgHjKmNpQrStUvWxYz",
  "created_at": "2024-10-30T23:58:27.427722Z",
  "created_by": {
    "id": "user_01WxYzAbCdEfGhJkMnPqRsTu",
    "type": "user"
  },
  "expires_at": "2024-10-30T23:58:27.427722Z",
  "key_type": "user",
  "name": "Developer Key",
  "partial_key_hint": "sk-ant-api03-R2D...igAA",
  "principal": {
    "type": "user_actor",
    "user_id": "user_01WxYzAbCdEfGhJkMnPqRsTu"
  },
  "scope": {
    "type": "workspace",
    "workspace_id": "wrkspc_01AbCdEfGhJkLmNpQrStUvWx"
  },
  "status": "active",
  "type": "api_key"
}
```

## Disable API Key

**POST** `/v1/organizations/api_keys/{api_key_id}/disable`

Turn an API key off until it's enabled again.

Its `status` becomes `inactive`, and requests that use it are refused.
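
A minimal sketch that disables a key and confirms the change from the returned object; `disable_key` is a hypothetical name, and the match assumes that `status` appears once in the response.

```bash
# Hypothetical helper: disable API key $1 and confirm the returned status.
disable_key() {
  local response
  response=$(curl -sS -f "https://api.anthropic.com/v1/organizations/api_keys/$1/disable" \
    -X POST \
    -H 'Content-Length: 0' \
    -H 'anthropic-version: 2026-10-21' \
    -H "Authorization: Bearer $ANTHROPIC_API_KEY") || return 1

  # Assumption: status appears once in the response.
  case $response in
    *'"status": "inactive"'* | *'"status":"inactive"'*)
      echo "disabled $1"
      ;;
    *)
      echo "unexpected response for $1: $response" >&2
      return 1
      ;;
  esac
}
```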

### Path parameters

- `api_key_id: string`

  ID of the API key.

### Headers

- `"anthropic-version": optional string`

  The version of the Claude API you want to use.

  Read more about [versioning and our version history](https://platform.claude.com/docs/en/api/versioning?sdk=http).

### Returns

- `BetaAPIKey object`

  - `type: "api_key"`

    Object type.

    For API Keys, this is always `"api_key"`.

    default: api_key

  - `id: string`

    ID of the API key.

  - `created_at: string`

    RFC 3339 datetime string indicating when the API Key was created.

    format: date-time

  - `created_by: BetaAPIKeyCreatedBy or null`

    The ID and type of the actor that created the API key, or `null` when the
    creator is not recorded (legacy, workload-identity-federated, or
    system-created keys).

    - `type: "service_account" or "user"`

      Type of the actor that created the object.

      - `"service_account"`

      - `"user"`

    - `id: string`

      ID of the actor that created the object.

  - `expires_at: string or null`

    RFC 3339 datetime string indicating when the API Key expires, or `null` if it never expires.

    format: date-time

  - `key_type: BetaAPIKeyType`

    Type of the API key.

    - `"user"` or `"service_account"`: acts as the user or service account in `principal`.
    - `"legacy_workspace"`: has a Workspace and no `principal`.
    - `"legacy_admin"`: an Admin API key, which has no Workspace and no `principal`.

    No type will ever need more data, because `principal` and `scope` hold it.

    - `"legacy_admin"`

    - `"legacy_workspace"`

    - `"service_account"`

    - `"user"`

  - `name: string`

    Name of the API key.

  - `partial_key_hint: string or null`

    Partially redacted hint for the API key.

  - `principal: BetaAPIKeyUserActor or BetaAPIKeyServiceAccountActor or null`

    The principal the API key acts as (a User or a Service Account), or `null` if the API key is not bound to a principal.

    - `BetaAPIKeyUserActor object`

      - `type: "user_actor"`

        Principal type. Always `"user_actor"` for a User.

        default: user_actor

      - `user_id: string`

        ID of the User the API key acts as.

    - `BetaAPIKeyServiceAccountActor object`

      - `type: "service_account_actor"`

        Principal type. Always `"service_account_actor"` for a Service Account.

        default: service_account_actor

      - `service_account_id: string`

        ID of the Service Account the API key acts as.

  - `scope: BetaAPIKeyOrganizationScope or BetaAPIKeyWorkspaceScope`

    Where the API key belongs: its Workspace (`{"type": "workspace", "workspace_id": "wrkspc_..."}`, with the Workspace's real ID even when it is the organization's default Workspace), or the organization (`{"type": "organization"}`) for an Admin API key or a principal-bound API key that has no Workspace.

    - `BetaAPIKeyOrganizationScope object`

      - `type: "organization"`

        Scope type. Always `"organization"`: the API key has no Workspace. Only a principal-bound API key or an Admin API key can have this scope.

        default: organization

    - `BetaAPIKeyWorkspaceScope object`

      - `type: "workspace"`

        Scope type. Always `"workspace"`: the API key belongs to one Workspace.

        default: workspace

      - `workspace_id: string`

        ID of the Workspace the API key belongs to, including when it is the organization's default Workspace.

  - `status: "active" or "archived" or "expired" or "inactive"`

    Status of the API key.

    - `"active"`

    - `"archived"`

    - `"expired"`

    - `"inactive"`

### Errors

Any method can also return the general [HTTP errors](https://platform.claude.com/docs/en/api/errors?sdk=http).

Each code below is the value of `error.details.error_code` in the response body.

- `api_key_requester_unconfirmed` (HTTP status 403)

  The API could not confirm that this request came from your organization, so it refused a change to an API key.

  - If you were updating an API key, the key did not change.
  - If you were archiving a service account, it is archived, but some of its API keys are not.
  - If you were removing a user, they are still a member, but they may be signed out and some of their API keys may be turned off.

  It is safe to send the same request again. If the error continues, contact Anthropic support and give them the `request_id` from this response.

- `sandbox_egress_restricted` (HTTP status 403)

  The request came from a Claude sandbox with restricted network access, and such a sandbox is not allowed to make this request. Send it from outside the sandbox, or from a sandbox with unrestricted network access.

### Example

```bash
curl https://api.anthropic.com/v1/organizations/api_keys/$API_KEY_ID/disable \
    -X POST \
    -H 'Content-Length: 0' \
    -H 'anthropic-version: 2026-10-21' \
    -H "Authorization: Bearer $ANTHROPIC_API_KEY"
```

#### Response (200)

```json
{
  "id": "apikey_01BcDeFgHjKmNpQrStUvWxYz",
  "created_at": "2024-10-30T23:58:27.427722Z",
  "created_by": {
    "id": "user_01WxYzAbCdEfGhJkMnPqRsTu",
    "type": "user"
  },
  "expires_at": "2024-10-30T23:58:27.427722Z",
  "key_type": "user",
  "name": "Developer Key",
  "partial_key_hint": "sk-ant-api03-R2D...igAA",
  "principal": {
    "type": "user_actor",
    "user_id": "user_01WxYzAbCdEfGhJkMnPqRsTu"
  },
  "scope": {
    "type": "workspace",
    "workspace_id": "wrkspc_01AbCdEfGhJkLmNpQrStUvWx"
  },
  "status": "active",
  "type": "api_key"
}
```

## Revoke API Key

**POST** `/v1/organizations/api_keys/{api_key_id}/revoke`

Turn an API key off for good. This can't be undone.

Its `status` becomes `archived`, and requests that use it are refused. If this
returns a 5xx error, the API key might still work, so send the request again.
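
A minimal sketch of that retry; the name `revoke_key`, the five attempts, the delays, and the choice to also retry when no response arrives are assumptions.

```bash
# Hypothetical helper: revoke API key $1, resending the request on 5xx errors.
revoke_key() {
  local attempt http_status
  # Assumption: five attempts with a growing delay is enough.
  for attempt in 1 2 3 4 5; do
    # Discard the body and keep the HTTP status; 000 stands for no response.
    http_status=$(curl -sS -o /dev/null -w '%{http_code}' \
      "https://api.anthropic.com/v1/organizations/api_keys/$1/revoke" \
      -X POST \
      -H 'Content-Length: 0' \
      -H 'anthropic-version: 2026-10-21' \
      -H "Authorization: Bearer $ANTHROPIC_API_KEY") || http_status=000

    case $http_status in
      2??) return 0 ;;
      5?? | 000) sleep $((attempt * 2)) ;; # the key might still work
      *)
        echo "revoke failed with HTTP $http_status" >&2
        return 1
        ;;
    esac
  done

  echo "revoke not confirmed: $1 might still work" >&2
  return 1
}
```

A nonzero exit status means the revocation was not confirmed, so treat the key as still usable.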

### Path parameters

- `api_key_id: string`

  ID of the API key.

### Headers

- `"anthropic-version": optional string`

  The version of the Claude API you want to use.

  Read more about [versioning and our version history](https://platform.claude.com/docs/en/api/versioning?sdk=http).

### Returns

- `BetaAPIKey object`

  - `type: "api_key"`

    Object type.

    For API Keys, this is always `"api_key"`.

    default: api_key

  - `id: string`

    ID of the API key.

  - `created_at: string`

    RFC 3339 datetime string indicating when the API Key was created.

    format: date-time

  - `created_by: BetaAPIKeyCreatedBy or null`

    The ID and type of the actor that created the API key, or `null` when the
    creator is not recorded (legacy, workload-identity-federated, or
    system-created keys).

    - `type: "service_account" or "user"`

      Type of the actor that created the object.

      - `"service_account"`

      - `"user"`

    - `id: string`

      ID of the actor that created the object.

  - `expires_at: string or null`

    RFC 3339 datetime string indicating when the API Key expires, or `null` if it never expires.

    format: date-time

  - `key_type: BetaAPIKeyType`

    Type of the API key.

    - `"user"` or `"service_account"`: acts as the user or service account in `principal`.
    - `"legacy_workspace"`: has a Workspace and no `principal`.
    - `"legacy_admin"`: an Admin API key, which has no Workspace and no `principal`.

    No type will ever need more data, because `principal` and `scope` hold it.

    - `"legacy_admin"`

    - `"legacy_workspace"`

    - `"service_account"`

    - `"user"`

  - `name: string`

    Name of the API key.

  - `partial_key_hint: string or null`

    Partially redacted hint for the API key.

  - `principal: BetaAPIKeyUserActor or BetaAPIKeyServiceAccountActor or null`

    The principal the API key acts as (a User or a Service Account), or `null` if the API key is not bound to a principal.

    - `BetaAPIKeyUserActor object`

      - `type: "user_actor"`

        Principal type. Always `"user_actor"` for a User.

        default: user_actor

      - `user_id: string`

        ID of the User the API key acts as.

    - `BetaAPIKeyServiceAccountActor object`

      - `type: "service_account_actor"`

        Principal type. Always `"service_account_actor"` for a Service Account.

        default: service_account_actor

      - `service_account_id: string`

        ID of the Service Account the API key acts as.

  - `scope: BetaAPIKeyOrganizationScope or BetaAPIKeyWorkspaceScope`

    Where the API key belongs: its Workspace (`{"type": "workspace", "workspace_id": "wrkspc_..."}`, with the Workspace's real ID even when it is the organization's default Workspace), or the organization (`{"type": "organization"}`) for an Admin API key or a principal-bound API key that has no Workspace.

    - `BetaAPIKeyOrganizationScope object`

      - `type: "organization"`

        Scope type. Always `"organization"`: the API key has no Workspace. Only a principal-bound API key or an Admin API key can have this scope.

        default: organization

    - `BetaAPIKeyWorkspaceScope object`

      - `type: "workspace"`

        Scope type. Always `"workspace"`: the API key belongs to one Workspace.

        default: workspace

      - `workspace_id: string`

        ID of the Workspace the API key belongs to, including when it is the organization's default Workspace.

  - `status: "active" or "archived" or "expired" or "inactive"`

    Status of the API key.

    - `"active"`

    - `"archived"`

    - `"expired"`

    - `"inactive"`

### Errors

Any method can also return the general [HTTP errors](https://platform.claude.com/docs/en/api/errors?sdk=http).

Each code below is the value of `error.details.error_code` in the response body.

- `api_key_requester_unconfirmed` (HTTP status 403)

  The API could not confirm that this request came from your organization, so it refused a change to an API key.

  - If you were updating an API key, the key did not change.
  - If you were archiving a service account, it is archived, but some of its API keys are not.
  - If you were removing a user, they are still a member, but they may be signed out and some of their API keys may be turned off.

  It is safe to send the same request again. If the error continues, contact Anthropic support and give them the `request_id` from this response.

- `sandbox_egress_restricted` (HTTP status 403)

  The request came from a Claude sandbox with restricted network access, and such a sandbox is not allowed to make this request. Send it from outside the sandbox, or from a sandbox with unrestricted network access.
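
Both codes share HTTP status 403 but call for different responses, so the status alone is not enough to decide what to do next. The following is a minimal sketch of that decision. The function name `next_action` and the action labels it prints are hypothetical and are not part of the API.

```bash
# Hypothetical helper: map an HTTP status ($1) and error_code ($2) to an action.
# The printed labels are made up for this example.
next_action() {
  case "$1:$2" in
    # Safe to send the same request again.
    403:api_key_requester_unconfirmed) echo "retry" ;;
    # Send the request from outside the restricted sandbox instead.
    403:sandbox_egress_restricted) echo "change_environment" ;;
    # Anything else falls under the general HTTP errors.
    *) echo "see_general_errors" ;;
  esac
}

next_action 403 sandbox_egress_restricted
```

If `jq` is available, `jq -r '.error.details.error_code'` reads the second argument from the response body.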

### Example

```bash
curl "https://api.anthropic.com/v1/organizations/api_keys/$API_KEY_ID/revoke" \
    -X POST \
    -H 'Content-Length: 0' \
    -H 'anthropic-version: 2026-10-21' \
    -H "Authorization: Bearer $ANTHROPIC_API_KEY"
```

#### Response (200)

```json
{
  "id": "apikey_01BcDeFgHjKmNpQrStUvWxYz",
  "created_at": "2024-10-30T23:58:27.427722Z",
  "created_by": {
    "id": "user_01WxYzAbCdEfGhJkMnPqRsTu",
    "type": "user"
  },
  "expires_at": "2024-10-30T23:58:27.427722Z",
  "key_type": "user",
  "name": "Developer Key",
  "partial_key_hint": "sk-ant-api03-R2D...igAA",
  "principal": {
    "type": "user_actor",
    "user_id": "user_01WxYzAbCdEfGhJkMnPqRsTu"
  },
  "scope": {
    "type": "workspace",
    "workspace_id": "wrkspc_01AbCdEfGhJkLmNpQrStUvWx"
  },
  "status": "active",
  "type": "api_key"
}
```
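
Since `api_key_requester_unconfirmed` is safe to retry, and the request should be sent again after a 5xx error, the request can be wrapped in a short retry loop. This is a minimal sketch: the function name `revoke_api_key`, the limit of three attempts, and the delay between attempts are assumptions, and the error code is matched as a plain substring of the body rather than parsed as JSON.

```bash
# Hypothetical helper: revoke the key whose ID is $1.
# Prints the response body to stdout on success, or to stderr on failure.
revoke_api_key() {
  local key_id="$1" attempt response http_status body
  # Assumption: three attempts is enough before giving up.
  for attempt in 1 2 3; do
    # -w appends the HTTP status on its own line after the body.
    response="$(curl -sS -w '\n%{http_code}' \
      "https://api.anthropic.com/v1/organizations/api_keys/$key_id/revoke" \
      -X POST \
      -H 'Content-Length: 0' \
      -H 'anthropic-version: 2026-10-21' \
      -H "Authorization: Bearer $ANTHROPIC_API_KEY")" || return 1
    http_status="$(printf '%s\n' "$response" | tail -n 1)"
    body="$(printf '%s\n' "$response" | sed '$d')"
    case "$http_status:$body" in
      200:*)
        printf '%s\n' "$body"
        return 0 ;;
      403:*api_key_requester_unconfirmed* | 5??:*)
        # Assumption: wait 1 s, then 2 s, between attempts.
        if [ "$attempt" -lt 3 ]; then sleep "$attempt"; fi ;;
      *)
        # Any other error is not retried.
        break ;;
    esac
  done
  printf '%s\n' "$body" >&2
  return 1
}
```

Call it as `revoke_api_key "$API_KEY_ID"`. The last error body goes to stderr, so its `request_id` is still available if you need to contact support.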

## Domain types

### Beta API Key

- `BetaAPIKey object`

  - `type: "api_key"`

    Object type.

    For API Keys, this is always `"api_key"`.

    default: api_key

  - `id: string`

    ID of the API key.

  - `created_at: string`

    RFC 3339 datetime string indicating when the API key was created.

    format: date-time

  - `created_by: BetaAPIKeyCreatedBy or null`

    The ID and type of the actor that created the API key, or `null` when the
    creator is not recorded (legacy, workload-identity-federated, or
    system-created keys).

    - `type: "service_account" or "user"`

      Type of the actor that created the object.

      - `"service_account"`

      - `"user"`

    - `id: string`

      ID of the actor that created the object.

  - `expires_at: string or null`

    RFC 3339 datetime string indicating when the API key expires, or `null` if it never expires.

    format: date-time

  - `key_type: BetaAPIKeyType`

    Type of the API key.

    - `"user"` or `"service_account"`: acts as the user or service account in `principal`.
    - `"legacy_workspace"`: has a Workspace and no `principal`.
    - `"legacy_admin"`: an Admin API key, which has no Workspace and no `principal`.

    No type will ever need additional fields, because `principal` and `scope` hold the type-specific data.

    - `"legacy_admin"`

    - `"legacy_workspace"`

    - `"service_account"`

    - `"user"`

  - `name: string`

    Name of the API key.

  - `partial_key_hint: string or null`

    Partially redacted hint for the API key, such as `sk-ant-api03-R2D...igAA`.

  - `principal: BetaAPIKeyUserActor or BetaAPIKeyServiceAccountActor or null`

    The principal the API key acts as (a User or a Service Account), or `null` if the API key is not bound to a principal.

    - `BetaAPIKeyUserActor object`

      - `type: "user_actor"`

        Principal type. Always `"user_actor"` for a User.

        default: user_actor

      - `user_id: string`

        ID of the User the API key acts as.

    - `BetaAPIKeyServiceAccountActor object`

      - `type: "service_account_actor"`

        Principal type. Always `"service_account_actor"` for a Service Account.

        default: service_account_actor

      - `service_account_id: string`

        ID of the Service Account the API key acts as.

  - `scope: BetaAPIKeyOrganizationScope or BetaAPIKeyWorkspaceScope`

    Where the API key belongs: a Workspace or the organization.

    A key that has a Workspace uses `{"type": "workspace", "workspace_id": "wrkspc_..."}`, with the Workspace's real ID even when it is the organization's default Workspace. An Admin API key, or a principal-bound API key that has no Workspace, uses `{"type": "organization"}`.

    - `BetaAPIKeyOrganizationScope object`

      - `type: "organization"`

        Scope type. Always `"organization"`: the API key has no Workspace. Only a principal-bound API key or an Admin API key can have this scope.

        default: organization

    - `BetaAPIKeyWorkspaceScope object`

      - `type: "workspace"`

        Scope type. Always `"workspace"`: the API key belongs to one Workspace.

        default: workspace

      - `workspace_id: string`

        ID of the Workspace the API key belongs to, including when it is the organization's default Workspace.

  - `status: "active" or "archived" or "expired" or "inactive"`

    Status of the API key.

    - `"active"`

    - `"archived"`

    - `"expired"`

    - `"inactive"`

### Beta API Key Created By

- `BetaAPIKeyCreatedBy object`

  - `type: "service_account" or "user"`

    Type of the actor that created the object.

    - `"service_account"`

    - `"user"`

  - `id: string`

    ID of the actor that created the object.

### Beta API Key Organization Scope

- `BetaAPIKeyOrganizationScope object`

  - `type: "organization"`

    Scope type. Always `"organization"`: the API key has no Workspace. Only a principal-bound API key or an Admin API key can have this scope.

    default: organization

### Beta API Key Service Account Actor

- `BetaAPIKeyServiceAccountActor object`

  - `type: "service_account_actor"`

    Principal type. Always `"service_account_actor"` for a Service Account.

    default: service_account_actor

  - `service_account_id: string`

    ID of the Service Account the API key acts as.

### Beta API Key Type

- `BetaAPIKeyType = "legacy_admin" or "legacy_workspace" or "service_account" or "user"`

  Type of an API key.

  - `"legacy_admin"`

  - `"legacy_workspace"`

  - `"service_account"`

  - `"user"`

### Beta API Key User Actor

- `BetaAPIKeyUserActor object`

  - `type: "user_actor"`

    Principal type. Always `"user_actor"` for a User.

    default: user_actor

  - `user_id: string`

    ID of the User the API key acts as.

### Beta API Key Workspace Scope

- `BetaAPIKeyWorkspaceScope object`

  - `type: "workspace"`

    Scope type. Always `"workspace"`: the API key belongs to one Workspace.

    default: workspace

  - `workspace_id: string`

    ID of the Workspace the API key belongs to, including when it is the organization's default Workspace.