---
title: Approve Connector Request
url: https://platform.claude.com/docs/en/api/beta/organization/connector_requests/approve
---

# Approve Connector Request

**POST** `/v1/organizations/connector_requests/{directory_connector_id}/approve`

Approve the organization's Connector Request for one directory connector: enable the
connector for the organization and approve every member waiting on it.

The connector is enabled exactly as when an owner enables it in claude.ai with no
options: under the listing's name and URL, without managed sign-in, and with no RBAC
Role assignment, so members whose role grants all connectors can use it at once. The
call also has these effects:

- Every waiting member is approved, with the calling key as `resolved_by` and one new
  `resolution_id` shared by all of them.
- Any Connector Request Block on the connector is removed.
- The returned Connector Request's `connector_id` is the enabled Connector's ID.

If the organization already has a Connector for the listing, nothing is created and the
members are approved against the existing Connector.
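
A script can confirm these effects by inspecting the returned object. The sketch below
assumes `jq` is installed and that a fully applied approval reports `status` as
`approved`, `blocked` as `false`, and a `mcpsrv_` ID in `connector_id`. The function name
`approval_complete` is hypothetical.

```bash
# Hypothetical helper: succeeds when the Connector Request JSON on stdin
# looks fully approved. Assumes jq is installed.
approval_complete() {
  # -e makes jq exit non-zero when the expression is false.
  jq -e '
    .status == "approved"
    and .blocked == false
    and ((.connector_id // "") | startswith("mcpsrv_"))
  ' > /dev/null
}
```

For example, `approval_complete < response.json && echo "done"` prints `done` only when
all three checks pass.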

The call is accepted while the Connector Request is `pending` or `approved`. If it is
`approved` and the organization still has the Connector, the call enables nothing and
only removes any block. If it is `denied`, the call returns a `400` with error code
`connector_request_denied`, because enabling a connector with nobody waiting would
leave the status `denied`. In that case, enable the connector in claude.ai's settings,
or remove any Connector Request Block and approve after a member asks again.
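
These rules can be read as a small decision table over `status` and `connector_id`. The
sketch below is one reading of it; the function name `approve_effect` and its output
labels are hypothetical, and the `approved` case with no Connector follows
the `connector_previously_removed` error.

```bash
# Hypothetical helper: describes what an approve call is expected to do.
#   $1: the request's status (pending, approved, or denied)
#   $2: its connector_id, or an empty string when the API returns null
approve_effect() {
  case "$1" in
    pending)
      if [ -n "$2" ]; then
        echo "approve members, remove block"
      else
        echo "enable connector, approve members, remove block"
      fi
      ;;
    approved)
      if [ -n "$2" ]; then
        echo "remove block only"
      else
        # The organization enabled the connector earlier and has since removed it.
        echo "400 connector_previously_removed"
      fi
      ;;
    denied)
      echo "400 connector_request_denied"
      ;;
    *)
      echo "unknown status: $1" >&2
      return 1
      ;;
  esac
}

approve_effect approved mcpsrv_example  # prints: remove block only
```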

While the organization has no Connector for the listing, some connectors cannot be
enabled through this API, and the call returns a `400` with one of these error codes:

- `connector_requires_setup`: the connector needs input at enable time that only
  claude.ai's settings can take. `details.setup` says which input.
- `connector_previously_removed`: the organization enabled the connector earlier and
  has since removed it.
- `legal_attestation_required`: the organization must accept legal terms each time it
  enables a connector. This applies to every connector.
- `connector_unavailable`: the connector cannot be enabled in claude.ai either.

In the first three cases, an owner can enable the connector in claude.ai, which approves
this request. In the last case, deny the request so that the members waiting on it are
answered.

Approvals that enable a connector are also rate limited per organization, in addition
to the Admin API's request limits. A `429` means nothing changed.
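
An automated approver needs to route these four failures to the right follow-up. A
minimal sketch, in which the function name `next_step` and its output labels are
hypothetical:

```bash
# Hypothetical helper: maps an enable-time error code to a follow-up action.
next_step() {
  case "$1" in
    connector_requires_setup | connector_previously_removed | legal_attestation_required)
      # Enabling the connector in claude.ai also approves the request.
      echo "ask an owner to enable it in claude.ai"
      ;;
    connector_unavailable)
      # Nobody can enable it, so answer the waiting members.
      echo "deny the request"
      ;;
    *)
      echo "not an enable-time error: $1" >&2
      return 1
      ;;
  esac
}

next_step connector_unavailable  # prints: deny the request
```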

Approval runs in steps that each take effect independently. A `503` means the call may
have stopped partway: a Connector it enabled stays enabled, members it approved stay
approved, and repeating the call finishes the remaining steps. A `503` with error code
`block_not_removed` means that every step except removing the block succeeded. Repeat
the call, or delete the Connector Request Block, to finish.
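
Because a `429` changes nothing and repeating the call after a `503` finishes it, both
can be retried. The sketch below retries with exponential backoff. The function names,
the `RETRY_DELAY` variable, the five-attempt limit, and the doubling delay are
assumptions for illustration, not values the API prescribes.

```bash
# Hypothetical helper: sends one approve call, writes the response body to the
# file in $2, and prints the HTTP status code.
approve_once() {
  curl -sS -o "$2" -w '%{http_code}' -X POST \
    "https://api.anthropic.com/v1/organizations/connector_requests/$1/approve" \
    -H 'Content-Length: 0' \
    -H 'anthropic-version: 2026-10-21' \
    -H 'anthropic-beta: ce-connectors-2026-09-16' \
    -H "Authorization: Bearer $ANTHROPIC_API_KEY"
}

# Hypothetical helper: retries 429 and 503, and stops on anything else.
approve_with_retry() {
  delay="${RETRY_DELAY:-1}"  # Assumed starting delay, in whole seconds.
  attempt=1
  while :; do
    code=$(approve_once "$1" "$2") || true  # curl reports 000 if no response arrived.
    case "$code" in
      200) return 0 ;;
      429 | 503) ;;  # Safe to repeat, so continue to the backoff below.
      *)
        echo "approve failed with HTTP $code" >&2
        return 1
        ;;
    esac
    if [ "$attempt" -ge 5 ]; then  # Assumed attempt limit.
      echo "giving up after $attempt attempts (HTTP $code)" >&2
      return 1
    fi
    sleep "$delay"
    delay=$((delay * 2))
    attempt=$((attempt + 1))
  done
}
```

Call it as `approve_with_retry "$DIRECTORY_CONNECTOR_ID" response.json`. After a failed
HTTP response, `response.json` holds the last error body for inspection.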

**Accepted credentials:** an Admin API key with the `write:connector_requests` scope.

Every request must include the beta header `anthropic-beta: ce-connectors-2026-09-16`. A request without it returns `404`, exactly as if the endpoint did not exist. The Connectors API is in beta and is available to Claude Enterprise organizations only. It is not available to Claude Platform (Claude Console) organizations, or to organizations with HIPAA readiness enabled.

## Path parameters

- `directory_connector_id: string`

  ID of the connector's listing in the connector directory (prefixed `mcpd_`), the same ID as `directory_connector.id` on Connector Requests and Connector Request Blocks.
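
The listing ID (`mcpd_`) is easy to confuse with the ID of an enabled Connector
(`mcpsrv_`). A client can check the prefix before building the URL, as in this minimal
sketch. The function name `approve_url` and the sample ID are hypothetical, and the check
covers only the prefix, not whether the listing exists.

```bash
# Hypothetical helper: prints the approve URL for a directory listing ID.
approve_url() {
  case "$1" in
    mcpd_?*)
      printf 'https://api.anthropic.com/v1/organizations/connector_requests/%s/approve\n' "$1"
      ;;
    mcpsrv_*)
      echo "got a Connector ID; pass directory_connector.id instead" >&2
      return 1
      ;;
    *)
      echo "expected an ID prefixed mcpd_" >&2
      return 1
      ;;
  esac
}

approve_url mcpd_example  # mcpd_example is a placeholder ID.
```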

## Headers

- `"anthropic-beta": array of AnthropicBeta`

  This endpoint is in beta: requests must send `ce-connectors-2026-09-16` in this header.

  - `string`

  - `"computer-use-2024-10-22"`

  - `"computer-use-2025-01-24"`

  - `"output-128k-2025-02-19"`

  - `"mcp-client-2025-04-04"`

  - `"mcp-client-2025-11-20"`

  - `"dev-full-thinking-2025-05-14"`

  - `"interleaved-thinking-2025-05-14"`

  - `"code-execution-2025-05-22"`

  - `"context-1m-2025-08-07"`

  - `"context-management-2025-06-27"`

  - `"model-context-window-exceeded-2025-08-26"`

  - `"fast-mode-2026-02-01"`

  - `"output-300k-2026-03-24"`

  - `"user-profiles-2026-03-24"`

  - `"user-profiles-2026-08-18"`

  - `"user-profiles-2026-09-04"`

  - `"advisor-tool-2026-03-01"`

  - `"managed-agents-2026-04-01"`

  - `"dreaming-2026-04-21"`

  - `"thinking-token-count-2026-05-13"`

  - `"server-side-fallback-2026-06-01"`

  - `"server-side-fallback-2026-07-01"`

  - `"fallback-credit-2026-06-01"`

  - `"fallback-credit-2026-07-01"`

  - `"agent-memory-2026-07-22"`

  - `"mid-conversation-tool-changes-2026-07-01"`

  - `"compact-2026-01-12"`

  - `"computer-use-2025-11-24"`

  - `"mcp-tunnels-2026-06-22"`

  - `"structured-outputs-2025-11-13"`

  - `"task-budgets-2026-03-13"`

  - `"thinking-display-updates-2026-08-18"`

  - `"mid-conversation-output-config-2026-07-01"`

  - `"thinking-binding-controls-2026-08-01"`

  - `"mid-conversation-system-clear-at-2026-08-21"`

  - `"compact-2026-09-04"`

  - `"inline-tools-2026-09-15"`

  - `"mcp-client-2026-09-15"`

  - `"ce-plugins-2026-09-01"`

  - `"spend-limit-reads-2026-09-26"`

  - `"telemetry-destinations-2026-08-11"`

  - `"webhooks-2026-10-07"`

  - `"admin-user-sign-out-2026-10-08"`

  - `"message-threads-2026-08-12"`

  - `"analytics-usage-cost-2026-08-24"`

  - `"experimental-claude-tag-2026-10-21"`

  - `"admin-ip-allowlist-2026-10-22"`

  - `"ce-claude-code-managed-settings-2026-10-06"`

  - `"ce-connectors-2026-09-16"`

  - `"ce-project-tags-2026-10-09"`

  - `"efs-2026-10-01"`

  - `"google-managed-data-controls-2026-09-01"`

  - `"mcp-client-2026-11-21"`

  - `"platform-efs-attestation-2026-11-05"`

  - `"resumption-2026-10-08"`

  - `"thinking-display-titles-2026-12-01"`

  - `"user-profiles-billing-2026-10-01"`
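
Since the header takes an array, a client that sends other beta values still has to
include the required one. The sketch below assumes multiple values are sent as one
comma-separated header; the names `beta_header` and `REQUIRED_BETA` are hypothetical.

```bash
REQUIRED_BETA="ce-connectors-2026-09-16"

# Hypothetical helper: prints an anthropic-beta header line that always starts
# with the required value. Assumes values are joined with commas.
beta_header() {
  value="$REQUIRED_BETA"
  for beta in "$@"; do
    # Skip the required value so it is not listed twice.
    [ "$beta" = "$REQUIRED_BETA" ] || value="$value,$beta"
  done
  printf 'anthropic-beta: %s\n' "$value"
}

beta_header ce-plugins-2026-09-01
# prints: anthropic-beta: ce-connectors-2026-09-16,ce-plugins-2026-09-01
```

Pass the result to `curl` as `-H "$(beta_header)"`.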

## Returns

- `BetaConnectorRequest object`

  The requests the organization's current members made for one directory connector,
  gathered into one object. It has no ID of its own and is addressed by
  `directory_connector.id`.

  - `type: "connector_request"`

    Object type. Always `connector_request`.

    default: connector_request

  - `blocked: boolean`

    Whether a Connector Request Block is set on the connector, so that members cannot ask for it.

  - `connector_id: string or null`

    ID of the organization's Connector for this listing (prefixed `mcpsrv_`), however it was added; null while the organization has none, including after it removed one.

  - `created_at: string`

    RFC 3339 datetime string: when the earliest of its current requesters asked.

    format: date-time

  - `directory_connector: BetaDirectoryConnector`

    The directory connector the members asked for.

    - `type: "directory_connector"`

      Object type. Always `directory_connector`.

      default: directory_connector

    - `id: string`

      Tagged ID of the directory listing (`mcpd_` prefix). The same for every organization; distinct from the `mcpsrv_` ID an organization's enabled connector has.

    - `description: string or null`

      The listing's one-line description; null when the listing gives none, or once delisted.

    - `directory_url: string or null`

      The listing's page in the connector directory on claude.ai; null when the listing has no page yet, or once delisted.

    - `name: string or null`

      The listing's display name as members see it; when the directory no longer lists the connector, the name it last gave it, or null.

    - `url: string or null`

      The origin (`scheme://host[:port]`) of the server's URL, never its path or query; null when the listing has no fixed URL (none, or one chosen at enable time), or once delisted.

  - `latest_requested_at: string`

    RFC 3339 datetime string: when a member most recently asked.

    format: date-time

  - `resolution_id: string or null`

    Identifies the decision that `status` reports (prefixed `rsln_`); the same on every requester that decision answered. It is null while `pending`, or when that decision was made before decisions had identifiers.

  - `resolved_at: string or null`

    RFC 3339 datetime string: when the decision that `status` reports was made; null while `pending`.

    format: date-time

  - `resolved_by: BetaConnectorRequestResolvedBy or null`

    Who made the decision that `status` reports: an `api_actor` for an Admin API key, named even after the key is deleted, or a `user_actor` for an owner in claude.ai. It is null while `pending`, when the deciding owner has left the organization or deleted their account, or when Anthropic enabled the connector.

    - `BetaConnectorUserActor object`

      A member of the organization, by identity only: their user ID, name and
      email address.

      - `type: "user_actor"`

        Actor type. Always `user_actor`.

        default: user_actor

      - `email_address: string or null`

        The member's email address; null if the account was deleted.

      - `name: string or null`

        The member's full name; null if not set or the account was deleted.

      - `user_id: string`

        Tagged ID of the user (`user_` prefix).

    - `BetaConnectorAPIActor object`

      The Admin API key that acted, identified by its ID.

      - `type: "api_actor"`

        Actor type. Always `api_actor`.

        default: api_actor

      - `api_key_id: string`

        Tagged ID of the API key (`apikey_` prefix).

  - `status: BetaConnectorRequestStatus`

    `pending` while any member is waiting for a decision; otherwise the most recent decision, `approved` or `denied`, whether made through this API or in claude.ai. It reports the requests, not whether the connector is enabled now.

    - `"approved"`

    - `"denied"`

    - `"pending"`
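
Reading this object means branching on `resolved_by.type`, handling the nullable fields,
and using `connector_id` rather than `status` to tell whether the organization has the
Connector now. A minimal sketch, assuming `jq` is installed; the function name
`summarize_request` and the output format are hypothetical.

```bash
# Hypothetical helper: prints a one-line summary of the Connector Request JSON
# on stdin. Assumes jq is installed.
summarize_request() {
  jq -r '
    # resolved_by is null, an api_actor, or a user_actor.
    (.resolved_by
      | if . == null then "nobody recorded"
        elif .type == "api_actor" then "API key \(.api_key_id)"
        # name and email_address can be null, so fall back to user_id.
        else "member \(.name // .email_address // .user_id)"
        end) as $who
    # status describes the requests; connector_id shows whether a Connector exists.
    | (if .connector_id == null then "no Connector"
       else "Connector \(.connector_id)"
       end) as $connector
    | "\(.status); resolved by \($who); \($connector)"
  '
}
```

Run it as `summarize_request < response.json`.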

## Errors

Any method can also return the general [HTTP errors](https://platform.claude.com/docs/en/api/errors?sdk=http).

Each code below is the value of `error.details.error_code` in the response body.

- `cmek_key_disabled` (HTTP status 400)

  The workspace's customer-managed encryption key is disabled or revoked. Re-enable the key, then retry.

- `connector_previously_removed` (HTTP status 400)

  The organization enabled this connector earlier and has since removed it. Only an owner in claude.ai can enable it again, and doing so approves the Connector Request.

- `connector_request_denied` (HTTP status 400)

  The Connector Request was denied and no member is waiting on it, so it cannot be approved. Enable the connector in claude.ai's settings, or remove any Connector Request Block and approve after a member asks again.

- `connector_requires_setup` (HTTP status 400)

  Enabling the connector needs input that only claude.ai's settings can take, so it cannot be enabled through this API. An owner who enables it in claude.ai approves the Connector Request.

- `connector_unavailable` (HTTP status 400)

  The connector cannot be enabled for the organization, through this API or in claude.ai: for example, the connector directory no longer lists it or does not offer it to the organization. Deny the Connector Request so that the members waiting on it are answered.

- `legal_attestation_required` (HTTP status 400)

  The organization must accept legal terms each time it enables a connector, which only a signed-in owner can do, so the connector cannot be enabled through this API. An owner who enables it in claude.ai approves the Connector Request.

- `too_many_connector_requests` (HTTP status 400)

  There are more connector requests than this endpoint can read in one call, and retrying will not help. The message says which filter, if any, narrows the call.

- `sandbox_egress_restricted` (HTTP status 403)

  The request came from a Claude sandbox with restricted network access, which is not allowed to make this request. Send it from outside the sandbox, or from a sandbox with unrestricted network access.

- `block_not_removed` (HTTP status 503)

  The connector was enabled and the Connector Request approved, but its Connector Request Block could not be removed. Repeat the request, or delete the block, to finish.
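
The codes above differ in whether repeating the call can help. The sketch below reads
`error.details.error_code` from a saved error body and groups the codes by that question.
It assumes `jq` is installed; the function names and the labels are hypothetical, and the
grouping is one reading of the descriptions above.

```bash
# Hypothetical helper: prints error.details.error_code from the JSON file in $1,
# or nothing when the body has no such field. Assumes jq is installed.
error_code() {
  jq -r '.error.details.error_code // empty' "$1"
}

# Hypothetical helper: says whether repeating the approve call can help.
retry_advice() {
  case "$1" in
    block_not_removed)
      echo "retry"
      ;;
    cmek_key_disabled | sandbox_egress_restricted | connector_request_denied)
      # Re-enable the key, send from elsewhere, or wait for a member to ask again.
      echo "retry once the cause is resolved"
      ;;
    connector_previously_removed | connector_requires_setup | connector_unavailable | \
      legal_attestation_required | too_many_connector_requests)
      echo "do not retry"
      ;;
    *)
      # No endpoint-specific code: fall back to the general HTTP errors.
      echo "check the HTTP status"
      ;;
  esac
}

retry_advice block_not_removed  # prints: retry
```

Combine the two as `retry_advice "$(error_code response.json)"`.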

## Example

```bash
curl "https://api.anthropic.com/v1/organizations/connector_requests/$DIRECTORY_CONNECTOR_ID/approve" \
    -X POST \
    -H 'Content-Length: 0' \
    -H 'anthropic-version: 2026-10-21' \
    -H 'anthropic-beta: ce-connectors-2026-09-16' \
    -H "Authorization: Bearer $ANTHROPIC_API_KEY"
```

### Response (200)

```json
{
  "blocked": true,
  "connector_id": "connector_id",
  "created_at": "2019-12-27T18:11:19.117Z",
  "directory_connector": {
    "id": "id",
    "description": "description",
    "directory_url": "directory_url",
    "name": "name",
    "type": "directory_connector",
    "url": "url"
  },
  "latest_requested_at": "2019-12-27T18:11:19.117Z",
  "resolution_id": "resolution_id",
  "resolved_at": "2019-12-27T18:11:19.117Z",
  "resolved_by": {
    "email_address": "email_address",
    "name": "name",
    "type": "user_actor",
    "user_id": "user_id"
  },
  "status": "approved",
  "type": "connector_request"
}
```