---
title: Approve Spend Limit Increase Request
url: https://platform.claude.com/docs/en/api/beta/organization/spend_limits/increase_requests/approve
---

# Approve Spend Limit Increase Request

**POST** `/v1/organizations/spend_limit_increase_requests/{spend_limit_increase_request_id}/approve`

Approve a pending spend limit increase request.

Sets the requester's per-user spend limit to `amount` and moves the
request to `approved`. If `period` is omitted, it defaults to the period
the member was blocked on. Anthropic emails the requester unless
`suppress_notification` is set.
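
A minimal sketch of an approval that relies on the default `period` and skips the email. The function name `approve_quietly` and the ID `slir_example` are hypothetical; the URL and headers are the ones this page documents, and `ANTHROPIC_API_KEY` is assumed to hold a key that is allowed to call this endpoint.

```bash
# Hypothetical helper: approve a request without notifying the requester.
# Assumption: ANTHROPIC_API_KEY is set in the environment.
approve_quietly() {
  local request_id=$1 amount=$2

  # "period" is left out of the body, so the blocked period applies.
  # Passing -d makes curl send a POST.
  curl -sS "https://api.anthropic.com/v1/organizations/spend_limit_increase_requests/${request_id}/approve" \
    -H 'Content-Type: application/json' \
    -H 'anthropic-version: 2026-10-21' \
    -H "Authorization: Bearer ${ANTHROPIC_API_KEY}" \
    -d "{\"amount\": \"${amount}\", \"suppress_notification\": true}"
}

# Usage (slir_example is a hypothetical request ID):
#   approve_quietly slir_example 75000
```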

## Path parameters

- `spend_limit_increase_request_id: string`

  ID of the spend limit increase request.

## Headers

- `"anthropic-version": optional string`

  The version of the Claude API you want to use.

  Read more in the [versioning and version history guide](https://platform.claude.com/docs/en/api/versioning?sdk=http).

## Body parameters

- `amount: string`

  New per-user spend limit, as a non-negative integer decimal string in the minor unit of the organization's billing currency (cents for USD): `"50000"` is $500.00.

- `period: optional BetaSpendLimitPeriod or null`

  Period the new limit applies to. Defaults to the period the member was blocked on.

  - `"daily"`

  - `"monthly"`

  - `"weekly"`

- `suppress_notification: optional boolean`

  When set, Anthropic does not email the requester about the approval.
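
Because `amount` is an integer string in minor units, a client usually converts a human-entered value before sending it. A minimal sketch of building the body, assuming a currency with two decimal places such as USD; `to_minor_units` and `build_approve_body` are hypothetical helpers, not part of the API.

```bash
# Hypothetical helper: convert "500" or "500.5" into minor units.
# Assumption: the currency has two decimal places (for example USD).
to_minor_units() {
  if [[ ! $1 =~ ^([0-9]+)(\.([0-9]{1,2}))?$ ]]; then
    echo "invalid amount: $1" >&2
    return 1
  fi
  local whole=${BASH_REMATCH[1]}
  local frac=${BASH_REMATCH[3]:-}00   # right-pad so ".5" becomes 50
  # 10# forces base 10, so leading zeros are not read as octal.
  echo $(( 10#$whole * 100 + 10#${frac:0:2} ))
}

# Hypothetical helper: print the JSON body, omitting unset optional fields.
build_approve_body() {
  local amount=$1 period=${2:-} suppress=${3:-}
  [[ $amount =~ ^[0-9]+$ ]] || return 1

  local body="{\"amount\": \"$amount\""
  case $period in
    '') ;;  # omitted: the blocked period applies
    daily|weekly|monthly) body+=", \"period\": \"$period\"" ;;
    *) echo "invalid period: $period" >&2; return 1 ;;
  esac
  if [[ $suppress == true ]]; then
    body+=', "suppress_notification": true'
  fi
  printf '%s}\n' "$body"
}

build_approve_body "$(to_minor_units 500)" monthly
# prints {"amount": "50000", "period": "monthly"}
```

Integer arithmetic avoids the rounding errors that floating-point multiplication can introduce for values such as `0.07`.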

## Returns

- `type: "spend_limit_increase_request"`

  default: spend_limit_increase_request

- `id: string`

- `actor: BetaSpendLimitIncreaseRequestActor`

  Who submitted the increase request.

  - `BetaSpendLimitUserActor object`

    A user within the organization. `name` and `email_address` are
    null when the underlying account is unavailable or has been deleted;
    `deleted` is true only for deleted accounts.

    - `type: "user_actor"`

      Actor type. Always `user_actor`.

      default: user_actor

    - `deleted: boolean`

      True only when the underlying account has been deleted.

      default: false

    - `email_address: string or null`

      The user's email address. Null when the account is unavailable or has been deleted.

    - `name: string or null`

      The user's current display name. Null when the account is unavailable, has been deleted, or has no name set.

    - `user_id: string`

      Tagged ID of the user.

  - `BetaSpendLimitScopedAPIKeyActor object`

    A scoped Admin API key acting on behalf of the organization.

    - `type: "scoped_api_key_actor"`

      default: scoped_api_key_actor

    - `scoped_api_key_id: string`

- `created_at: string`

  format: date-time

- `period: BetaSpendLimitPeriod`

  - `"daily"`

  - `"monthly"`

  - `"weekly"`

- `resolution: BetaSpendLimitIncreaseRequestResolution or null`

  How the request was resolved, or `null` while it is pending.

  - `BetaSpendLimitIncreaseRequestDecisionResolution object`

    The request was resolved in some way other than automatic approval: an
    approve or deny call to this API, an admin's action in claude.ai, or an
    action by Anthropic.

    - `type: "decision"`

      Always `decision` for this variant.

      default: decision

  - `BetaSpendLimitIncreaseRequestAutoApprovalResolution object`

    The request was approved automatically under the organization's
    auto-approval setting. The member's per-user limit for the request's
    `period` was raised by a fixed amount for the rest of that period. While
    the raise is in place, that limit's `auto_raise` field says when it
    expires.

    - `type: "auto_approval"`

      Always `auto_approval` for this variant.

      default: auto_approval

    - `amount: string`

      The per-user limit the approval set, as a non-negative integer decimal string in the minor unit of `currency`.

    - `currency: string`

      ISO 4217 code of the currency of `amount` and `increase_amount`.

    - `increase_amount: string`

      The amount the approval added to the limit that blocked the member, as a non-negative integer decimal string in the minor unit of `currency`.

- `resolved_at: string or null`

  format: date-time

- `resolved_by: BetaSpendLimitIncreaseRequestResolvedBy or null`

  Who approved or denied the increase request.

  - `BetaSpendLimitUserActor object`

    A user within the organization. `name` and `email_address` are
    null when the underlying account is unavailable or has been deleted;
    `deleted` is true only for deleted accounts.

  - `BetaSpendLimitScopedAPIKeyActor object`

    A scoped Admin API key acting on behalf of the organization.

- `spend_limit: BetaSpendLimit or null`

  A configured spend limit: a cap on metered spend for one scope and period.

  - `type: "spend_limit"`

    Object type. Always `spend_limit`.

    default: spend_limit

  - `id: string`

    Unique tagged ID of the spend limit (`spl_...`).

  - `amount: string or null`

    Limit amount as a non-negative integer decimal string in the minor unit of `currency` (cents for USD): `"50000"` is $500.00. `null` means no numeric cap is configured at this scope; check the effective-limit report (`GET /spend_limits/effective`) to see whether a limit applies.

  - `auto_raise: BetaSpendLimitAutoRaise or null`

    Read-only. The automatic raise on this limit, or `null` if it has none. Only a Claude Enterprise member's per-user limit can have one. The raise is set when the member's spend limit increase request is approved automatically, and Anthropic reverts the limit some time after the raise's `expires_at`.

    Setting the limit to a different amount before the revert, through this API or in claude.ai, ends the raise permanently: this field becomes `null` and the limit is not reverted, even if a later write sets the raised amount again. Setting the same amount leaves the raise in place, and the limit still reverts. An automatic approval in a later period can start a new raise on the same limit.

    - `expires_at: string`

      RFC 3339 datetime at which the raise expires: the start of the limit's next period. The limit keeps the raised amount until Anthropic reverts it some time later, so this can be in the past.

      format: date-time

    - `reverts_to: BetaSpendLimitAutoRaiseRevertsTo`

      What the revert does: restore the member's earlier per-user amount, or remove this limit so an inherited one applies again.

      - `BetaSpendLimitAutoRaiseRevertsToAmount object`

        The member had a per-user limit before the raise. The revert restores
        this amount.

        - `type: "amount"`

          Always `amount` for this variant.

          default: amount

        - `amount: string`

          The per-user limit the member had before the raise, as a non-negative integer decimal string in the minor unit of the limit's `currency`.

      - `BetaSpendLimitAutoRaiseRevertsToInherited object`

        The member had no per-user limit for this period before the raise. The
        revert removes this limit, and any inherited limit applies again.

        - `type: "inherited"`

          Always `inherited` for this variant.

          default: inherited

    - `spend_limit_increase_request_id: string`

      Tagged ID (`slir_...`) of the spend limit increase request whose automatic approval set this limit.

  - `created_at: string`

    RFC 3339 datetime at which the spend limit was created.

    format: date-time

  - `currency: string`

    ISO 4217 code of the organization's billing currency; the unit for `amount`.

  - `is_enabled: boolean`

    Read-only. For the `organization` limit, `false` when extra usage is switched off for this organization; `amount` is kept and applies again when extra usage is switched back on. Always `true` for other limits.

  - `period: BetaSpendLimitPeriod`

    Length of the window the limit resets over. `amount` caps spend within each period.

  - `scope: BetaSpendLimitUserScope or BetaSpendLimitSeatTierScope or BetaSpendLimitRBACGroupScope or 4 more`

    What the limit applies to. A tagged union on `type`; each variant carries the identifier for its scope.

    - `BetaSpendLimitUserScope object`

      Scope selecting a single member of the organization.

      - `type: "user"`

        Scope type. Always `user` for this scope.

        default: user

      - `user_id: string`

        Tagged ID of the member the spend limit applies to.

    - `BetaSpendLimitSeatTierScope object`

      - `type: "seat_tier"`

        default: seat_tier

      - `seat_tier: string`

    - `BetaSpendLimitRBACGroupScope object`

      - `type: "rbac_group"`

        default: rbac_group

      - `rbac_group_id: string`

    - `BetaSpendLimitOrganizationServiceScope object`

      - `type: "organization_service"`

        default: organization_service

      - `service: string`

    - `BetaSpendLimitOrganizationScope object`

      - `type: "organization"`

        default: organization

    - `BetaSpendLimitWorkspaceScope object`

      Scope selecting one workspace of a Claude Console organization.

      - `type: "workspace"`

        Scope type. Always `workspace` for this scope.

        default: workspace

      - `workspace_id: string`

        Tagged ID of the workspace the spend limit applies to.

    - `BetaSpendLimitUsageTierScope object`

      Scope of the monthly spend cap Anthropic sets for a Claude Console
      organization from its usage tier, or a higher cap Anthropic granted the
      organization. Read-only; its `created_at` and `updated_at` are the
      organization's creation time, so `amount` can change while `updated_at` stays
      the same.

      - `type: "usage_tier"`

        Scope type. Always `usage_tier` for this scope.

        default: usage_tier

  - `updated_at: string`

    RFC 3339 datetime at which the spend limit was last modified.

    format: date-time

- `spend_summary: BetaSpendSummary or null`

  Per-member effective-limit report row (`GET /spend_limits/effective`).

  - `actor: BetaSpendLimitUserActor or BetaSpendLimitScopedAPIKeyActor`

    - `BetaSpendLimitUserActor object`

      A user within the organization. `name` and `email_address` are
      null when the underlying account is unavailable or has been deleted;
      `deleted` is true only for deleted accounts.

    - `BetaSpendLimitScopedAPIKeyActor object`

      A scoped Admin API key acting on behalf of the organization.

  - `amount: string or null`

    Effective limit amount as a non-negative integer decimal string in the minor unit of `currency` (cents for USD). `null` means no limit applies for this row's `period`. Each period resolves independently, so another period may still cap this member.

  - `auto_raise: BetaSpendLimitAutoRaise or null`

    The `auto_raise` of the limit that `spend_limit_id` identifies: `null` unless `source` is the member's own per-user limit (type `user`) and that limit has an automatic raise.

  - `currency: string`

    ISO 4217 code of the organization's billing currency; the unit for `amount` and `period_to_date_spend`.

  - `period: BetaSpendLimitPeriod`

    Period this row's effective limit and spend are reported for.

  - `period_to_date_spend: string`

    The member's spend so far in the current period, as a non-negative decimal string in the minor unit of `currency` (cents for USD). Because metered usage is not rounded to whole cents, the value may carry fractional minor units up to three decimal places (e.g. `"12050.5"`). Reads as `"0"` when the spend reading is temporarily unavailable.

  - `scope: BetaSpendLimitUserScope or BetaSpendLimitSeatTierScope or BetaSpendLimitRBACGroupScope or 4 more`

    - `BetaSpendLimitUserScope object`

      Scope selecting a single member of the organization.

    - `BetaSpendLimitSeatTierScope object`

    - `BetaSpendLimitRBACGroupScope object`

    - `BetaSpendLimitOrganizationServiceScope object`

    - `BetaSpendLimitOrganizationScope object`

    - `BetaSpendLimitWorkspaceScope object`

      Scope selecting one workspace of a Claude Console organization.

    - `BetaSpendLimitUsageTierScope object`

      Scope of the monthly spend cap Anthropic sets for a Claude Console
      organization from its usage tier, or a higher cap Anthropic granted the
      organization. Read-only; its `created_at` and `updated_at` are the
      organization's creation time, so `amount` can change while `updated_at` stays
      the same.

  - `source: BetaSpendLimitUserScope or BetaSpendLimitSeatTierScope or BetaSpendLimitRBACGroupScope or 4 more`

    - `BetaSpendLimitUserScope object`

      Scope selecting a single member of the organization.

    - `BetaSpendLimitSeatTierScope object`

    - `BetaSpendLimitRBACGroupScope object`

    - `BetaSpendLimitOrganizationServiceScope object`

    - `BetaSpendLimitOrganizationScope object`

    - `BetaSpendLimitWorkspaceScope object`

      Scope selecting one workspace of a Claude Console organization.

    - `BetaSpendLimitUsageTierScope object`

      Scope of the monthly spend cap Anthropic sets for a Claude Console
      organization from its usage tier, or a higher cap Anthropic granted the
      organization. Read-only; its `created_at` and `updated_at` are the
      organization's creation time, so `amount` can change while `updated_at` stays
      the same.

  - `spend_limit_id: string`

- `status: BetaSpendLimitIncreaseRequestStatus`

  - `"approved"`

  - `"denied"`

  - `"pending"`
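
Two values can be derived from these fields: the headroom left in a `spend_summary` row, and the limit that blocked the member before an `auto_approval` resolution. A minimal sketch, assuming the fields have already been extracted from the JSON and that a `null` amount is passed as the literal word `null`; both function names are hypothetical.

```bash
# Hypothetical helper: headroom left in one spend_summary row, in minor units.
# Assumption: a JSON null amount is passed as the string "null".
remaining_minor_units() {
  local amount=$1 spent=$2
  if [[ $amount == null ]]; then
    echo "no limit for this period"
    return 0
  fi
  [[ $spent =~ ^([0-9]+)(\.([0-9]{1,3}))?$ ]] || return 1

  # Work in thousandths of a minor unit so the arithmetic stays exact.
  local whole=${BASH_REMATCH[1]}
  local frac=${BASH_REMATCH[3]:-}000
  local spent_milli=$(( 10#$whole * 1000 + 10#${frac:0:3} ))
  local left=$(( 10#$amount * 1000 - spent_milli ))
  if (( left < 0 )); then
    left=0   # clamp when spend has passed the limit
  fi
  printf '%d.%03d\n' $(( left / 1000 )) $(( left % 1000 ))
}

# Hypothetical helper: the blocking limit is resolution.amount minus
# resolution.increase_amount.
blocking_limit() {
  echo $(( 10#$1 - 10#$2 ))
}

remaining_minor_units 50000 12050.5   # prints 37949.500
blocking_limit 60000 10000            # prints 50000 (illustrative values)
```

Since `period_to_date_spend` reads as `"0"` when the reading is unavailable, a headroom equal to the full `amount` is not proof that the member has spent nothing.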

## Errors

Any method can also return the general [HTTP errors](https://platform.claude.com/docs/en/api/errors?sdk=http).

Each code below is the value of `error.details.error_code` in the response body.

- `sandbox_egress_restricted` (HTTP status 403)

  The request came from a Claude sandbox with restricted network access, which is not allowed to make this request. Send it from outside the sandbox, or from a sandbox with unrestricted network access.
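
A client can branch on the status and `error.details.error_code` together. A minimal sketch in which `error_code_of` and `explain_failure` are hypothetical helpers and the sample body is trimmed to the one field named above; the `sed` match is a simplification that assumes `error_code` appears once, and a real JSON parser is safer.

```bash
# Hypothetical helper: pull error_code out of a response body.
# Assumption: "error_code" occurs once; this is not a full JSON parser.
error_code_of() {
  printf '%s' "$1" | tr -d '\n' |
    sed -n 's/.*"error_code"[[:space:]]*:[[:space:]]*"\([^"]*\)".*/\1/p'
}

# Hypothetical helper: turn a failed response into a short message.
explain_failure() {
  local status=$1 code
  code=$(error_code_of "$2")
  if [[ $status == 403 && $code == sandbox_egress_restricted ]]; then
    echo "resend from outside the restricted sandbox"
  else
    echo "HTTP $status (error_code: ${code:-none})"
  fi
}

# Illustrative body, trimmed to the documented field.
sample='{"error": {"details": {"error_code": "sandbox_egress_restricted"}}}'
explain_failure 403 "$sample"   # prints resend from outside the restricted sandbox
```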

## Example

```bash
# Approve the request with a monthly limit of 50000 minor units ($500.00 in USD).
curl "https://api.anthropic.com/v1/organizations/spend_limit_increase_requests/$SPEND_LIMIT_INCREASE_REQUEST_ID/approve" \
    -H 'Content-Type: application/json' \
    -H 'anthropic-version: 2026-10-21' \
    -H "Authorization: Bearer $ANTHROPIC_API_KEY" \
    -d '{
          "amount": "50000",
          "period": "monthly"
        }'
```

### Response (200)

```json
{
  "id": "id",
  "actor": {
    "deleted": true,
    "email_address": "email_address",
    "name": "name",
    "type": "user_actor",
    "user_id": "user_01WxYzAbCdEfGhJkMnPqRsTu"
  },
  "created_at": "2019-12-27T18:11:19.117Z",
  "period": "daily",
  "resolution": {
    "type": "decision"
  },
  "resolved_at": "2019-12-27T18:11:19.117Z",
  "resolved_by": {
    "deleted": true,
    "email_address": "email_address",
    "name": "name",
    "type": "user_actor",
    "user_id": "user_01WxYzAbCdEfGhJkMnPqRsTu"
  },
  "spend_limit": {
    "id": "id",
    "amount": "50000",
    "auto_raise": {
      "expires_at": "2019-12-27T18:11:19.117Z",
      "reverts_to": {
        "amount": "50000",
        "type": "amount"
      },
      "spend_limit_increase_request_id": "spend_limit_increase_request_id"
    },
    "created_at": "2019-12-27T18:11:19.117Z",
    "currency": "USD",
    "is_enabled": true,
    "period": "daily",
    "scope": {
      "type": "user",
      "user_id": "user_01WxYzAbCdEfGhJkMnPqRsTu"
    },
    "type": "spend_limit",
    "updated_at": "2019-12-27T18:11:19.117Z"
  },
  "spend_summary": {
    "actor": {
      "deleted": true,
      "email_address": "email_address",
      "name": "name",
      "type": "user_actor",
      "user_id": "user_01WxYzAbCdEfGhJkMnPqRsTu"
    },
    "amount": "50000",
    "auto_raise": {
      "expires_at": "2019-12-27T18:11:19.117Z",
      "reverts_to": {
        "amount": "50000",
        "type": "amount"
      },
      "spend_limit_increase_request_id": "spend_limit_increase_request_id"
    },
    "currency": "USD",
    "period": "daily",
    "period_to_date_spend": "12050.5",
    "scope": {
      "type": "user",
      "user_id": "user_01WxYzAbCdEfGhJkMnPqRsTu"
    },
    "source": {
      "type": "user",
      "user_id": "user_01WxYzAbCdEfGhJkMnPqRsTu"
    },
    "spend_limit_id": "spend_limit_id"
  },
  "status": "approved",
  "type": "spend_limit_increase_request"
}
```
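
The `auto_raise` object in this response follows the rules listed under Returns: a write of the same amount keeps the raise, a write of a different amount ends it, and only an active raise is reverted. A minimal local model of those rules, not Anthropic's implementation; every function name, variable, and amount here is hypothetical.

```bash
# Hypothetical model of one per-user limit. An empty limit_amount means
# the per-user limit was removed and any inherited limit applies.

# Start a raise: raised amount, reverts_to.type, and reverts_to.amount if any.
start_raise() {
  limit_amount=$1
  reverts_type=$2
  reverts_amount=${3:-}
  raise_active=true
}

# A write of a different amount ends the raise permanently.
write_limit() {
  if [[ $raise_active == true && $1 != "$limit_amount" ]]; then
    raise_active=false
  fi
  limit_amount=$1
}

# The revert that runs some time after expires_at; a no-op if the raise ended.
apply_revert() {
  [[ $raise_active == true ]] || return 0
  case $reverts_type in
    amount)    limit_amount=$reverts_amount ;;
    inherited) limit_amount="" ;;
  esac
  raise_active=false
}

start_raise 60000 amount 50000
write_limit 60000       # same amount: the raise stays in place
apply_revert
echo "$limit_amount"    # prints 50000

start_raise 60000 amount 50000
write_limit 70000       # different amount: the raise ends
write_limit 60000       # restoring the raised amount does not revive it
apply_revert
echo "$limit_amount"    # prints 60000
```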