---
title: Apps
url: https://platform.claude.com/docs/en/api/beta/organization/analytics/apps
---

# Apps

## Apps › Chat › Projects

### Get Chat Project Usage

**GET** `/v1/organizations/analytics/apps/chat/projects`

Get per-project activity for a given day or date range, with cursor-based pagination.

Returns activity metrics for each project in the organization, sorted by
project ID. Use `group_by[]` to break projects out per member or per RBAC
group, and `filter[]` to scope results; the parameter descriptions list the
supported dimensions. Available to organizations on a Claude Enterprise
plan. Requires an API key with the `read:analytics` scope.
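
As a minimal sketch of how `group_by[]` and `filter[]` combine in one request, the function below asks for a single day of activity broken out per member, with up to 100 filters. The name `projects_by_user` is a hypothetical helper, not part of the API; the URL and headers are taken from this page's example, and it assumes `ANTHROPIC_API_KEY` holds a key with the `read:analytics` scope.

```bash
# Hypothetical helper: one day of project activity, grouped by member.
# Usage: projects_by_user DATE [DIMENSION:VALUE...]
projects_by_user() {
  day=$1
  shift
  # Replace each "dimension:value" argument with a repeated filter[] parameter.
  for f in "$@"; do
    set -- "$@" --data-urlencode "filter[]=$f"
    shift
  done
  # --get sends the --data-urlencode values as a query string instead of a body.
  curl --get --globoff --silent --show-error \
    https://api.anthropic.com/v1/organizations/analytics/apps/chat/projects \
    -H 'anthropic-version: 2026-10-21' \
    -H "Authorization: Bearer $ANTHROPIC_API_KEY" \
    --data-urlencode "date=$day" \
    --data-urlencode 'group_by[]=user_id' \
    "$@"
}
```

For example, `projects_by_user 2026-03-02 "rbac_group_id:$GROUP_A" "rbac_group_id:$GROUP_B"` (with placeholder variables for two group ids) matches users in either group, while adding a `project_id:` filter narrows that result further.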

#### Query parameters

- `date: optional string`

  UTC date in YYYY-MM-DD format. The day to get project activity for, no earlier than 2026-01-01. Data is typically available with a 1-day lag (the lag varies by query; the error for a too-recent date names the latest available day) and may be revised by a few percent over the following days.

  format: date

- `ending_date: optional string`

  UTC date in YYYY-MM-DD format. End of the date range (exclusive); only valid with `starting_date`, and at most 366 days after it. Data is typically available with a 1-day lag (the lag varies by query; the error for a too-recent date names the latest available day), so this can be at most today. When omitted, it defaults to today; that default is resolved once, when the first page is served, and reused for the rest of the pagination sequence.

  format: date

- `"filter[]": optional array of string`

  Filters as `dimension:value`, e.g. `filter[]=rbac_group_id:{id}`. Repeat the parameter to combine filters: values within one dimension are combined with OR, and different dimensions are combined with AND. Supported dimensions on this endpoint: `project_id`, `rbac_group_id`, `user_id`. An unsupported dimension returns 400. At most 100 entries.

  Value forms: `project_id` takes a tagged project id (`claude_proj_...`). `rbac_group_id` takes the tagged id (`rbac_group_...`, as emitted in responses and by the spend-limits API) or a bare group UUID, and matches users who held the group at any point during each covered UTC day (time-of-usage attribution). `user_id` takes a tagged user id (`user_...`), as emitted in responses.

  maxItems: 100

- `"group_by[]": optional array of BetaAnalyticsProjectGroupBy`

  Dimensions to break results out by (e.g. `group_by[]=user_id`). Supported on this endpoint: `rbac_group_id`, `user_id`; an unsupported dimension returns 400. Grouped rows carry the requested dimension values as additional fields and paginate like ungrouped responses via `next_page`. `rbac_group_id` attributes a user to every group they held at any point during each covered UTC day, so grouped rows can overlap and their sum can exceed org-level totals. At most 100 entries.

  maxItems: 100

  - `"rbac_group_id"`

  - `"user_id"`

- `limit: optional number`

  Number of results per page (1-1000, default 100).

  minimum: 1, maximum: 1000

- `order: optional BetaAnalyticsOrder`

  Sort direction: `asc` or `desc`. Applies to `order_by`, or to the endpoint's default sort field when `order_by` is omitted. Defaults to `asc` for the endpoint's default sort field and to `desc` when `order_by` names a metric (a top-N ranking).

  - `"asc"`

  - `"desc"`

- `order_by: optional string`

  Sort field. Supported on this endpoint: `project_id`, which is also the default. An unsupported value returns 400. Sending `order_by`, or `order` on its own, also returns 400 if the request has `group_by[]` or a filter on `rbac_group_id` or `user_id`.

- `page: optional string`

  Opaque cursor from a previous response's `next_page` field.

- `starting_date: optional string`

  UTC date in YYYY-MM-DD format. Start of a date range (inclusive), no earlier than 2026-01-01. Use either `date` or `starting_date`, not both. Data is typically available with a 1-day lag (the lag varies by query; the error for a too-recent date names the latest available day) and may be revised by a few percent over the following days.

  Enables rollup mode: one row per entity, aggregated over the whole range. Additive counters are summed across days, and a distinct count is never summed where summing could double-count. Instead, its range value is recomputed exactly over the window, approximated with typical error under 2%, or null; for creation-event counts, whose per-day values cannot overlap, it is a per-day sum that is itself exact. Each field's own description says which applies.

  format: date
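
Several of the parameters above constrain one another. The following sketch checks those combinations locally before a request is sent; `check_params` is a hypothetical helper that takes unencoded `name=value` arguments, covers only the combination rules stated on this page, and does not validate dates, limits, or ids.

```bash
# Hypothetical helper: returns 0 if the combination looks valid, 1 otherwise.
# Usage: check_params NAME=VALUE...
check_params() {
  has_date=0 has_start=0 has_end=0 has_sort=0 has_breakdown=0
  for p in "$@"; do
    case $p in
      date=*) has_date=1 ;;
      starting_date=*) has_start=1 ;;
      ending_date=*) has_end=1 ;;
      order=* | order_by=*) has_sort=1 ;;
      # Any grouping, or a filter on group or user, rules out explicit sorting.
      'group_by[]='* | 'filter[]=rbac_group_id:'* | 'filter[]=user_id:'*)
        has_breakdown=1 ;;
    esac
  done

  if [ "$has_date" -eq 1 ] && [ "$has_start" -eq 1 ]; then
    echo 'use either date or starting_date, not both' >&2
    return 1
  fi
  if [ "$has_end" -eq 1 ] && [ "$has_start" -eq 0 ]; then
    echo 'ending_date requires starting_date' >&2
    return 1
  fi
  if [ "$has_sort" -eq 1 ] && [ "$has_breakdown" -eq 1 ]; then
    echo 'order/order_by conflict with group_by[] or a group/user filter' >&2
    return 1
  fi
  return 0
}
```

For example, `check_params starting_date=2026-03-01 ending_date=2026-04-01` passes; because `ending_date` is exclusive, that range covers March 1 through March 31.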

#### Headers

- `"anthropic-version": optional string`

  The version of the Claude API you want to use.

  Read more in the [versioning and version history documentation](https://platform.claude.com/docs/en/api/versioning?sdk=http).

#### Returns

- `data: array of BetaAnalyticsProjectActivity`

  - `created_at: string or null`

    Project creation timestamp in RFC 3339 format. Null if the project was deleted before attribution was recorded.

    format: date-time

  - `created_by: BetaAnalyticsUser or null`

    User who created the project. Null if the project was deleted before attribution was recorded, or if the creator's account no longer exists.

    - `type: "user"`

      Object type. Always `user`.

      default: user

    - `id: string`

      Tagged user identifier (e.g. `user_...`).

    - `email_address: string`

      Email address of the user.

  - `distinct_conversation_count: number or null`

    Number of distinct conversations in the project. Null on aggregated rows where a distinct count cannot be computed.

  - `distinct_user_count: number`

    Number of distinct users who used the project on the requested day or, in date-range mode, over the requested window. The range value is recomputed as an exact distinct count over the window, never summed from per-day values.

  - `message_count: number`

    Number of messages sent in the project on the requested day.

  - `project_id: string`

    Tagged project identifier (e.g. `claude_proj_...`).

  - `project_name: string`

    Name of the project.

  - `rbac_group_id: optional string or null`

    Tagged RBAC group identifier (`rbac_group_...`), matching the spend-limits API spelling. Present only when the request grouped by `rbac_group_id`.

  - `rbac_group_name: optional string or null`

    Resolved RBAC group display name, returned alongside `rbac_group_id` when name resolution is available. Null if the group has been deleted or its name could not be resolved; `rbac_group_id` remains the stable key.

  - `user_id: optional string or null`

    Tagged user identifier (e.g. `user_...`). Present only when the request grouped by `user_id`.

- `next_page: string or null`

  Opaque cursor for the next page, or null if there are no more results.
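
Two kinds of client-side sums over these fields can overcount: adding per-day `distinct_user_count` values across a range, and adding rows grouped by `rbac_group_id`. The sketch below illustrates both with small, made-up inputs; the users, groups, counts, and variable names are hypothetical and are not API output.

```bash
# Hypothetical activity log for one project: "day user".
activity='2026-03-01 user_a
2026-03-01 user_b
2026-03-02 user_a
2026-03-02 user_c'

# Summing per-day distinct counts counts user_a once per active day.
sum_of_daily=$(printf '%s\n' "$activity" | sort -u | awk 'END { print NR }')
# A distinct count over the whole window counts each user once.
range_distinct=$(printf '%s\n' "$activity" | awk '{ print $2 }' | sort -u | awk 'END { print NR }')

# Hypothetical per-user rows: "user messages comma-separated-groups".
members='user_a 10 rbac_group_x,rbac_group_y
user_b 5 rbac_group_x'

# Each message counted once.
org_total=$(printf '%s\n' "$members" | awk '{ t += $2 } END { print t }')
# Each message counted once per group the user held.
grouped_sum=$(printf '%s\n' "$members" | awk '{ t += $2 * split($3, g, ",") } END { print t }')

echo "users: daily sum=$sum_of_daily, range distinct=$range_distinct"  # 4 vs 3
echo "messages: org total=$org_total, grouped sum=$grouped_sum"        # 15 vs 25
```

For a range total of distinct users, request the range with `starting_date` rather than adding daily responses; for org-level totals, prefer an ungrouped request.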

#### Example

```bash
curl https://api.anthropic.com/v1/organizations/analytics/apps/chat/projects \
    -H 'anthropic-version: 2026-10-21' \
    -H "Authorization: Bearer $ANTHROPIC_API_KEY"
```

##### Response (200)

```json
{
  "data": [
    {
      "created_at": "2019-12-27T18:11:19.117Z",
      "created_by": {
        "id": "id",
        "email_address": "email_address",
        "type": "user"
      },
      "distinct_conversation_count": 0,
      "distinct_user_count": 0,
      "message_count": 0,
      "project_id": "project_id",
      "project_name": "project_name",
      "rbac_group_id": "rbac_group_id",
      "rbac_group_name": "rbac_group_name",
      "user_id": "user_id"
    }
  ],
  "next_page": "next_page"
}
```
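
To read every page, pass each response's `next_page` back as `page` until it is null. A minimal sketch, assuming the original query parameters should be repeated on every request and that cursors contain no escaped quotes; `fetch_page` and `fetch_all_pages` are hypothetical helper names.

```bash
# Hypothetical helper: fetch one page; extra arguments are passed to curl.
fetch_page() {
  curl --get --globoff --silent --show-error --fail \
    https://api.anthropic.com/v1/organizations/analytics/apps/chat/projects \
    -H 'anthropic-version: 2026-10-21' \
    -H "Authorization: Bearer $ANTHROPIC_API_KEY" \
    "$@"
}

# Hypothetical helper: print each page's JSON body until next_page is null.
fetch_all_pages() {
  cursor=''
  while :; do
    # Assumption: the original parameters are resent alongside the cursor.
    if [ -n "$cursor" ]; then
      body=$(fetch_page "$@" --data-urlencode "page=$cursor") || return 1
    else
      body=$(fetch_page "$@") || return 1
    fi
    printf '%s\n' "$body"
    # Matches only a string cursor, so a null next_page yields an empty value.
    cursor=$(printf '%s\n' "$body" | sed -n 's/.*"next_page": *"\([^"]*\)".*/\1/p')
    [ -n "$cursor" ] || break
  done
}
```

For example, `fetch_all_pages --data-urlencode date=2026-03-02 --data-urlencode limit=1000` uses the maximum page size to reduce round trips. The `sed` extraction avoids extra dependencies; a JSON parser such as `jq` would be more robust in production scripts.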