---
title: Apps
url: https://platform.claude.com/docs/en/api/beta/organization/apps
---

# Apps

## Apps › Project Tag Keys

### List Project Tag Keys

**GET** `/v1/organizations/apps/project_tag_keys`

List the organization's tag keys, newest first.

**Accepted credentials:** an organization-level Admin API key with the `read:project_tags` scope.

Every request must include the beta header `anthropic-beta: ce-project-tags-2026-10-09`. The SDKs and the `ant` CLI send it for you. A request without it, or from an organization that doesn't have access to project tags, returns `404`. The Admin API for project tags is in beta for eligible Claude Enterprise organizations. See [Before you begin](https://platform.claude.com/docs/en/manage-claude/project-tags?sdk=http#before-you-begin).

#### Query parameters

- `include_archived: optional boolean`

  Whether to include archived tag keys. Defaults to `false`.

  default: false

- `limit: optional number`

  Number of items to return per page.

  Defaults to `20`. Ranges from `1` to `1000`.

  default: 20, minimum: 1, maximum: 1000

- `page: optional string`

  Cursor from the previous response's `next_page`. Send it with the same `include_archived` value as the request that returned it; otherwise, the request returns `400`.

  maxLength: 1024

#### Headers

- `"anthropic-version": optional string`

  The version of the Claude API you want to use.

  Read more about [versioning and the version history](https://platform.claude.com/docs/en/api/versioning?sdk=http).

- `"anthropic-beta": array of AnthropicBeta`

  This endpoint is in beta: requests must send `ce-project-tags-2026-10-09` in this header.

  - `string`

  - `"computer-use-2024-10-22"`

  - `"computer-use-2025-01-24"`

  - `"output-128k-2025-02-19"`

  - `"mcp-client-2025-04-04"`

  - `"mcp-client-2025-11-20"`

  - `"dev-full-thinking-2025-05-14"`

  - `"interleaved-thinking-2025-05-14"`

  - `"code-execution-2025-05-22"`

  - `"context-1m-2025-08-07"`

  - `"context-management-2025-06-27"`

  - `"model-context-window-exceeded-2025-08-26"`

  - `"fast-mode-2026-02-01"`

  - `"output-300k-2026-03-24"`

  - `"user-profiles-2026-03-24"`

  - `"user-profiles-2026-08-18"`

  - `"user-profiles-2026-09-04"`

  - `"advisor-tool-2026-03-01"`

  - `"managed-agents-2026-04-01"`

  - `"dreaming-2026-04-21"`

  - `"thinking-token-count-2026-05-13"`

  - `"server-side-fallback-2026-06-01"`

  - `"server-side-fallback-2026-07-01"`

  - `"fallback-credit-2026-06-01"`

  - `"fallback-credit-2026-07-01"`

  - `"agent-memory-2026-07-22"`

  - `"mid-conversation-tool-changes-2026-07-01"`

  - `"compact-2026-01-12"`

  - `"computer-use-2025-11-24"`

  - `"mcp-tunnels-2026-06-22"`

  - `"structured-outputs-2025-11-13"`

  - `"task-budgets-2026-03-13"`

  - `"thinking-display-updates-2026-08-18"`

  - `"mid-conversation-output-config-2026-07-01"`

  - `"thinking-binding-controls-2026-08-01"`

  - `"mid-conversation-system-clear-at-2026-08-21"`

  - `"compact-2026-09-04"`

  - `"inline-tools-2026-09-15"`

  - `"mcp-client-2026-09-15"`

  - `"ce-plugins-2026-09-01"`

  - `"spend-limit-reads-2026-09-26"`

  - `"telemetry-destinations-2026-08-11"`

  - `"webhooks-2026-10-07"`

  - `"admin-user-sign-out-2026-10-08"`

  - `"message-threads-2026-08-12"`

  - `"analytics-usage-cost-2026-08-24"`

  - `"experimental-claude-tag-2026-10-21"`

  - `"admin-ip-allowlist-2026-10-22"`

  - `"ce-claude-code-managed-settings-2026-10-06"`

  - `"ce-connectors-2026-09-16"`

  - `"ce-project-tags-2026-10-09"`

  - `"efs-2026-10-01"`

  - `"google-managed-data-controls-2026-09-01"`

  - `"mcp-client-2026-11-21"`

  - `"platform-efs-attestation-2026-11-05"`

  - `"resumption-2026-10-08"`

  - `"thinking-display-titles-2026-12-01"`

  - `"user-profiles-billing-2026-10-01"`

#### Returns

- `data: array of BetaProjectTagKey`

  Tag keys on this page, newest first.

  - `type: "project_tag_key"`

    Object type. Always `project_tag_key`.

    default: project_tag_key

  - `id: string`

    ID of the tag key (prefixed `tkey_`).

  - `allow_any_value: boolean`

    Whether a project can be given a value that is not on the key's list. If `true`, it can be given any valid value except one that is archived on the key's list. If `false`, it can be given only a value that is active on the key's list.

  - `allow_on_chats_and_sessions: boolean`

    Whether the tag key is also allowed on chats and sessions. Always `false` while the key is archived.

  - `archived_at: string or null`

    RFC 3339 datetime at which the tag key was archived, or `null` while it is active.

    format: date-time

  - `created_at: string`

    RFC 3339 datetime at which the tag key was created.

    format: date-time

  - `key: string`

    The key's name, as it appears in a project's `tags`.

- `next_page: string or null`

  Opaque cursor for the next page, or `null` if there are no more results. Pass it as `page`.
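
To read every tag key, pass each `next_page` back as `page` until it is `null`. The following is a minimal sketch of that loop. The function name `list_all_tag_keys` is hypothetical, and the `sed` extraction assumes the cursor contains no escaped quotes.

```bash
# Hypothetical helper: print every page of tag keys, archived keys included.
list_all_tag_keys() {
  page=""
  while :; do
    # include_archived stays the same on every request, as the cursor requires.
    # page is omitted on the first request and URL-encoded on later ones.
    body=$(curl -sS --fail -G https://api.anthropic.com/v1/organizations/apps/project_tag_keys \
        -H 'anthropic-version: 2026-10-21' \
        -H 'anthropic-beta: ce-project-tags-2026-10-09' \
        -H "Authorization: Bearer $ANTHROPIC_API_KEY" \
        -d include_archived=true \
        -d limit=1000 \
        ${page:+--data-urlencode "page=$page"}) || return 1
    printf '%s\n' "$body"
    # Assumption: the cursor has no escaped quotes. A null next_page yields an empty string.
    page=$(printf '%s\n' "$body" | sed -n 's/.*"next_page": *"\([^"]*\)".*/\1/p')
    [ -n "$page" ] || break
  done
}
```

The cursor is opaque, so the sketch URL-encodes it and passes it back without inspecting it. A JSON parser such as `jq` is a more robust way to read `next_page`.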

#### Errors

Any method can also return the general [HTTP errors](https://platform.claude.com/docs/en/api/errors?sdk=http).

Each code below is the value of `error.details.error_code` in the response body.

- `cmek_key_disabled` (HTTP status 400)

  The workspace's customer-managed encryption key is disabled or revoked. Re-enable the key, then retry.

- `sandbox_egress_restricted` (HTTP status 403)

  The request came from a Claude sandbox with restricted network access, and such sandboxes cannot make this request. Send it from outside the sandbox, or from a sandbox with unrestricted network access.
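
A script can branch on `error.details.error_code` rather than on the HTTP status alone. This is a minimal sketch: `explain_error` and its messages are hypothetical, and it assumes `error_code` appears once in the error response body.

```bash
# Hypothetical helper: read an error response body on stdin and print a suggested action.
explain_error() {
  # Assumption: "error_code" appears once in the body, under error.details.
  code=$(sed -n 's/.*"error_code": *"\([^"]*\)".*/\1/p')
  case "$code" in
    cmek_key_disabled)
      echo "Re-enable the customer-managed encryption key, then retry." ;;
    sandbox_egress_restricted)
      echo "Send the request from outside the restricted sandbox." ;;
    *)
      # Any other code, or no code at all.
      echo "See the general HTTP errors." ;;
  esac
}
```

When capturing an error body for this purpose, leave off curl's `--fail` option, which discards the response body on HTTP errors.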

#### Example

```bash
curl https://api.anthropic.com/v1/organizations/apps/project_tag_keys \
    -H 'anthropic-version: 2026-10-21' \
    -H 'anthropic-beta: ce-project-tags-2026-10-09' \
    -H "Authorization: Bearer $ANTHROPIC_API_KEY"
```

##### Response (200)

```json
{
  "data": [
    {
      "id": "id",
      "allow_any_value": true,
      "allow_on_chats_and_sessions": true,
      "archived_at": "2019-12-27T18:11:19.117Z",
      "created_at": "2019-12-27T18:11:19.117Z",
      "key": "key",
      "type": "project_tag_key"
    }
  ],
  "next_page": "next_page"
}
```

### Get Project Tag Key

**GET** `/v1/organizations/apps/project_tag_keys/{project_tag_key_id}`

Retrieve a tag key, archived or not.

**Accepted credentials:** an organization-level Admin API key with the `read:project_tags` scope.

Every request must include the beta header `anthropic-beta: ce-project-tags-2026-10-09`. The SDKs and the `ant` CLI send it for you. A request without it, or from an organization that doesn't have access to project tags, returns `404`. The Admin API for project tags is in beta for eligible Claude Enterprise organizations. See [Before you begin](https://platform.claude.com/docs/en/manage-claude/project-tags?sdk=http#before-you-begin).

#### Path parameters

- `project_tag_key_id: string`

  ID of the tag key (prefixed `tkey_`).

#### Headers

- `"anthropic-version": optional string`

  The version of the Claude API you want to use.

  Read more about [versioning and the version history](https://platform.claude.com/docs/en/api/versioning?sdk=http).

- `"anthropic-beta": array of AnthropicBeta`

  This endpoint is in beta: requests must send `ce-project-tags-2026-10-09` in this header.

  - `string`

  - `"computer-use-2024-10-22"`

  - `"computer-use-2025-01-24"`

  - `"output-128k-2025-02-19"`

  - `"mcp-client-2025-04-04"`

  - `"mcp-client-2025-11-20"`

  - `"dev-full-thinking-2025-05-14"`

  - `"interleaved-thinking-2025-05-14"`

  - `"code-execution-2025-05-22"`

  - `"context-1m-2025-08-07"`

  - `"context-management-2025-06-27"`

  - `"model-context-window-exceeded-2025-08-26"`

  - `"fast-mode-2026-02-01"`

  - `"output-300k-2026-03-24"`

  - `"user-profiles-2026-03-24"`

  - `"user-profiles-2026-08-18"`

  - `"user-profiles-2026-09-04"`

  - `"advisor-tool-2026-03-01"`

  - `"managed-agents-2026-04-01"`

  - `"dreaming-2026-04-21"`

  - `"thinking-token-count-2026-05-13"`

  - `"server-side-fallback-2026-06-01"`

  - `"server-side-fallback-2026-07-01"`

  - `"fallback-credit-2026-06-01"`

  - `"fallback-credit-2026-07-01"`

  - `"agent-memory-2026-07-22"`

  - `"mid-conversation-tool-changes-2026-07-01"`

  - `"compact-2026-01-12"`

  - `"computer-use-2025-11-24"`

  - `"mcp-tunnels-2026-06-22"`

  - `"structured-outputs-2025-11-13"`

  - `"task-budgets-2026-03-13"`

  - `"thinking-display-updates-2026-08-18"`

  - `"mid-conversation-output-config-2026-07-01"`

  - `"thinking-binding-controls-2026-08-01"`

  - `"mid-conversation-system-clear-at-2026-08-21"`

  - `"compact-2026-09-04"`

  - `"inline-tools-2026-09-15"`

  - `"mcp-client-2026-09-15"`

  - `"ce-plugins-2026-09-01"`

  - `"spend-limit-reads-2026-09-26"`

  - `"telemetry-destinations-2026-08-11"`

  - `"webhooks-2026-10-07"`

  - `"admin-user-sign-out-2026-10-08"`

  - `"message-threads-2026-08-12"`

  - `"analytics-usage-cost-2026-08-24"`

  - `"experimental-claude-tag-2026-10-21"`

  - `"admin-ip-allowlist-2026-10-22"`

  - `"ce-claude-code-managed-settings-2026-10-06"`

  - `"ce-connectors-2026-09-16"`

  - `"ce-project-tags-2026-10-09"`

  - `"efs-2026-10-01"`

  - `"google-managed-data-controls-2026-09-01"`

  - `"mcp-client-2026-11-21"`

  - `"platform-efs-attestation-2026-11-05"`

  - `"resumption-2026-10-08"`

  - `"thinking-display-titles-2026-12-01"`

  - `"user-profiles-billing-2026-10-01"`

#### Returns

- `BetaProjectTagKey object`

  One tag key the organization defined in claude.ai.

  - `type: "project_tag_key"`

    Object type. Always `project_tag_key`.

    default: project_tag_key

  - `id: string`

    ID of the tag key (prefixed `tkey_`).

  - `allow_any_value: boolean`

    Whether a project can be given a value that is not on the key's list. If `true`, it can be given any valid value except one that is archived on the key's list. If `false`, it can be given only a value that is active on the key's list.

  - `allow_on_chats_and_sessions: boolean`

    Whether the tag key is also allowed on chats and sessions. Always `false` while the key is archived.

  - `archived_at: string or null`

    RFC 3339 datetime at which the tag key was archived, or `null` while it is active.

    format: date-time

  - `created_at: string`

    RFC 3339 datetime at which the tag key was created.

    format: date-time

  - `key: string`

    The key's name, as it appears in a project's `tags`.
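
The `allow_any_value` rule can be written as a small decision table. In this sketch, `value_allowed` and the labels `active`, `archived`, and `unlisted` are hypothetical, and it assumes the key itself is active and the value is otherwise valid.

```bash
# Hypothetical helper: succeed if a project can be given a value for an active key.
# $1: the key's allow_any_value (true or false)
# $2: the value's state on the key's list (hypothetical labels: active, archived, unlisted)
value_allowed() {
  case "$2" in
    active)   return 0 ;;          # allowed in both modes
    archived) return 1 ;;          # rejected in both modes
    unlisted) [ "$1" = true ] ;;   # allowed only when the key accepts any value
    *)        return 2 ;;          # unknown label
  esac
}
```

Only unlisted values depend on `allow_any_value`: `value_allowed true unlisted` succeeds and `value_allowed false unlisted` fails.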

#### Errors

Any method can also return the general [HTTP errors](https://platform.claude.com/docs/en/api/errors?sdk=http).

Each code below is the value of `error.details.error_code` in the response body.

- `cmek_key_disabled` (HTTP status 400)

  The workspace's customer-managed encryption key is disabled or revoked. Re-enable the key, then retry.

- `sandbox_egress_restricted` (HTTP status 403)

  The request came from a Claude sandbox with restricted network access, and such sandboxes cannot make this request. Send it from outside the sandbox, or from a sandbox with unrestricted network access.

#### Example

```bash
curl "https://api.anthropic.com/v1/organizations/apps/project_tag_keys/$PROJECT_TAG_KEY_ID" \
    -H 'anthropic-version: 2026-10-21' \
    -H 'anthropic-beta: ce-project-tags-2026-10-09' \
    -H "Authorization: Bearer $ANTHROPIC_API_KEY"
```

##### Response (200)

```json
{
  "id": "id",
  "allow_any_value": true,
  "allow_on_chats_and_sessions": true,
  "archived_at": "2019-12-27T18:11:19.117Z",
  "created_at": "2019-12-27T18:11:19.117Z",
  "key": "key",
  "type": "project_tag_key"
}
```

## Apps › Project Tag Keys › Values

### List Project Tag Values

**GET** `/v1/organizations/apps/project_tag_keys/{project_tag_key_id}/values`

List the values on a tag key's list, ordered by their lowercase form.

If the key's `allow_any_value` is `true`, the request returns a `400` with error code `tag_key_not_list`, even if the key still has a list from before it was switched to allow any value.

**Accepted credentials:** an organization-level Admin API key with the `read:project_tags` scope.

Every request must include the beta header `anthropic-beta: ce-project-tags-2026-10-09`. The SDKs and the `ant` CLI send it for you. A request without it, or from an organization that doesn't have access to project tags, returns `404`. The Admin API for project tags is in beta for eligible Claude Enterprise organizations. See [Before you begin](https://platform.claude.com/docs/en/manage-claude/project-tags?sdk=http#before-you-begin).

#### Path parameters

- `project_tag_key_id: string`

  ID of the tag key (prefixed `tkey_`).

#### Query parameters

- `include_archived: optional boolean`

  Whether to include archived values. Defaults to `false`.

  default: false

- `limit: optional number`

  Number of items to return per page.

  Defaults to `20`. Ranges from `1` to `100`.

  default: 20, minimum: 1, maximum: 100

- `page: optional string`

  Cursor from the previous response's `next_page`. Send it with the same `include_archived` and `prefix` values as the request that returned it; otherwise, the request returns `400`.

  maxLength: 48000

- `prefix: optional string`

  Only return values that begin with this text, ignoring letter case. Must be 1 to 256 characters.

  minLength: 1, maxLength: 256
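
A `prefix` can contain spaces or other characters that need URL encoding. This minimal sketch checks the length and fetches the first page of matches; the function name `list_values_with_prefix` is hypothetical.

```bash
# Hypothetical helper: fetch the first page of values that begin with a prefix.
# $1: tag key ID, $2: prefix
list_values_with_prefix() {
  key_id=$1
  prefix=$2
  # prefix must be 1 to 256 characters.
  if [ "${#prefix}" -lt 1 ] || [ "${#prefix}" -gt 256 ]; then
    echo "prefix must be 1 to 256 characters" >&2
    return 1
  fi
  # -G sends the data as a query string; --data-urlencode escapes the prefix.
  curl -sS -G "https://api.anthropic.com/v1/organizations/apps/project_tag_keys/$key_id/values" \
      -H 'anthropic-version: 2026-10-21' \
      -H 'anthropic-beta: ce-project-tags-2026-10-09' \
      -H "Authorization: Bearer $ANTHROPIC_API_KEY" \
      -d limit=100 \
      --data-urlencode "prefix=$prefix"
}
```

For example, `list_values_with_prefix "$PROJECT_TAG_KEY_ID" "team a"` also matches values that begin with `Team A`, because the match ignores letter case.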

#### Headers

- `"anthropic-version": optional string`

  The version of the Claude API you want to use.

  Read more about [versioning and the version history](https://platform.claude.com/docs/en/api/versioning?sdk=http).

- `"anthropic-beta": array of AnthropicBeta`

  This endpoint is in beta: requests must send `ce-project-tags-2026-10-09` in this header.

  - `string`

  - `"computer-use-2024-10-22"`

  - `"computer-use-2025-01-24"`

  - `"output-128k-2025-02-19"`

  - `"mcp-client-2025-04-04"`

  - `"mcp-client-2025-11-20"`

  - `"dev-full-thinking-2025-05-14"`

  - `"interleaved-thinking-2025-05-14"`

  - `"code-execution-2025-05-22"`

  - `"context-1m-2025-08-07"`

  - `"context-management-2025-06-27"`

  - `"model-context-window-exceeded-2025-08-26"`

  - `"fast-mode-2026-02-01"`

  - `"output-300k-2026-03-24"`

  - `"user-profiles-2026-03-24"`

  - `"user-profiles-2026-08-18"`

  - `"user-profiles-2026-09-04"`

  - `"advisor-tool-2026-03-01"`

  - `"managed-agents-2026-04-01"`

  - `"dreaming-2026-04-21"`

  - `"thinking-token-count-2026-05-13"`

  - `"server-side-fallback-2026-06-01"`

  - `"server-side-fallback-2026-07-01"`

  - `"fallback-credit-2026-06-01"`

  - `"fallback-credit-2026-07-01"`

  - `"agent-memory-2026-07-22"`

  - `"mid-conversation-tool-changes-2026-07-01"`

  - `"compact-2026-01-12"`

  - `"computer-use-2025-11-24"`

  - `"mcp-tunnels-2026-06-22"`

  - `"structured-outputs-2025-11-13"`

  - `"task-budgets-2026-03-13"`

  - `"thinking-display-updates-2026-08-18"`

  - `"mid-conversation-output-config-2026-07-01"`

  - `"thinking-binding-controls-2026-08-01"`

  - `"mid-conversation-system-clear-at-2026-08-21"`

  - `"compact-2026-09-04"`

  - `"inline-tools-2026-09-15"`

  - `"mcp-client-2026-09-15"`

  - `"ce-plugins-2026-09-01"`

  - `"spend-limit-reads-2026-09-26"`

  - `"telemetry-destinations-2026-08-11"`

  - `"webhooks-2026-10-07"`

  - `"admin-user-sign-out-2026-10-08"`

  - `"message-threads-2026-08-12"`

  - `"analytics-usage-cost-2026-08-24"`

  - `"experimental-claude-tag-2026-10-21"`

  - `"admin-ip-allowlist-2026-10-22"`

  - `"ce-claude-code-managed-settings-2026-10-06"`

  - `"ce-connectors-2026-09-16"`

  - `"ce-project-tags-2026-10-09"`

  - `"efs-2026-10-01"`

  - `"google-managed-data-controls-2026-09-01"`

  - `"mcp-client-2026-11-21"`

  - `"platform-efs-attestation-2026-11-05"`

  - `"resumption-2026-10-08"`

  - `"thinking-display-titles-2026-12-01"`

  - `"user-profiles-billing-2026-10-01"`

#### Returns

- `data: array of BetaProjectTagValue`

  Listed values on this page, ordered by their lowercase form.

  - `type: "project_tag_value"`

    Object type. Always `project_tag_value`.

    default: project_tag_value

  - `archived_at: string or null`

    RFC 3339 datetime at which the value was archived, or `null` while it is active.

    format: date-time

  - `created_at: string`

    RFC 3339 datetime at which the tag key first had this value, whether it was added to the list or set on a project.

    format: date-time

  - `project_tag_key_id: string`

    ID of the tag key the value belongs to (prefixed `tkey_`).

  - `value: string`

    The value's text. Unique within its tag key and matched exactly, including letter case.

- `next_page: string or null`

  Opaque cursor for the next page, or `null` if there are no more results. Pass it as `page`.

#### Errors

Any method can also return the general [HTTP errors](https://platform.claude.com/docs/en/api/errors?sdk=http).

Each code below is the value of `error.details.error_code` in the response body.

- `cmek_key_disabled` (HTTP status 400)

  The workspace's customer-managed encryption key is disabled or revoked. Re-enable the key, then retry.

- `tag_key_not_list` (HTTP status 400)

  The tag key accepts any value, so this API does not list its values or add values to it. An owner can switch it to a list in claude.ai's settings.

- `sandbox_egress_restricted` (HTTP status 403)

  The request came from a Claude sandbox with restricted network access, and such sandboxes cannot make this request. Send it from outside the sandbox, or from a sandbox with unrestricted network access.
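
One way to avoid `tag_key_not_list` is to retrieve the key first and list its values only when `allow_any_value` is `false`. This is a sketch; `tag_api_get` and `list_values_if_listed` are hypothetical names.

```bash
# Hypothetical helper: send a GET request with the required headers.
tag_api_get() {
  curl -sS --fail "$1" \
      -H 'anthropic-version: 2026-10-21' \
      -H 'anthropic-beta: ce-project-tags-2026-10-09' \
      -H "Authorization: Bearer $ANTHROPIC_API_KEY"
}

# Hypothetical helper: print the first page of values, or skip keys that accept any value.
# $1: tag key ID
list_values_if_listed() {
  url="https://api.anthropic.com/v1/organizations/apps/project_tag_keys/$1"
  key=$(tag_api_get "$url") || return 1
  if printf '%s\n' "$key" | grep -q '"allow_any_value": *true'; then
    echo "Key $1 accepts any value; skipping." >&2
    return 0
  fi
  tag_api_get "$url/values"
}
```

An owner could change the key's setting between the two requests, so a caller should still be ready to handle `tag_key_not_list`.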

#### Example

```bash
curl "https://api.anthropic.com/v1/organizations/apps/project_tag_keys/$PROJECT_TAG_KEY_ID/values" \
    -H 'anthropic-version: 2026-10-21' \
    -H 'anthropic-beta: ce-project-tags-2026-10-09' \
    -H "Authorization: Bearer $ANTHROPIC_API_KEY"
```

##### Response (200)

```json
{
  "data": [
    {
      "archived_at": "2019-12-27T18:11:19.117Z",
      "created_at": "2019-12-27T18:11:19.117Z",
      "project_tag_key_id": "project_tag_key_id",
      "type": "project_tag_value",
      "value": "value"
    }
  ],
  "next_page": "next_page"
}
```

### Add Project Tag Value

**POST** `/v1/organizations/apps/project_tag_keys/{project_tag_key_id}/values`

Add a value to a tag key's list. A value that's already on the list is returned unchanged. If it's archived, it stays archived, so check `archived_at` in the response.

If the key's `allow_any_value` is `true`, the request returns a `400` with error code `tag_key_not_list`. If the key is archived, it returns a `400` with error code `tag_key_archived`.

**Accepted credentials:** an organization-level Admin API key with the `write:project_tags` scope.

Every request must include the beta header `anthropic-beta: ce-project-tags-2026-10-09`. The SDKs and the `ant` CLI send it for you. A request without it, or from an organization that doesn't have access to project tags, returns `404`. The Admin API for project tags is in beta for eligible Claude Enterprise organizations. See [Before you begin](https://platform.claude.com/docs/en/manage-claude/project-tags?sdk=http#before-you-begin).

A write that returns `503` may still have been applied. Retrying it is safe.
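
A minimal retry sketch follows. The function name `add_value_with_retry`, the limit of three attempts, and the linear backoff are assumptions chosen for illustration, not API requirements.

```bash
# Hypothetical helper: add a value, retrying only on 503.
# $1: tag key ID, $2: JSON request body
add_value_with_retry() {
  attempt=1
  # Assumption: three attempts, waiting 1s and then 2s between them.
  while [ "$attempt" -le 3 ]; do
    # Discard the body and keep only the HTTP status code.
    code=$(curl -sS -o /dev/null -w '%{http_code}' \
        "https://api.anthropic.com/v1/organizations/apps/project_tag_keys/$1/values" \
        -H 'Content-Type: application/json' \
        -H 'anthropic-version: 2026-10-21' \
        -H 'anthropic-beta: ce-project-tags-2026-10-09' \
        -H "Authorization: Bearer $ANTHROPIC_API_KEY" \
        -d "$2") || return 1
    case "$code" in
      200) return 0 ;;
      503) [ "$attempt" -eq 3 ] || sleep "$attempt" ;;
      *)   echo "Request failed with HTTP $code" >&2; return 1 ;;
    esac
    attempt=$((attempt + 1))
  done
  return 1
}
```

If the first attempt was applied, the retry finds the value already on the list and returns it unchanged.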

#### Path parameters

- `project_tag_key_id: string`

  ID of the tag key (prefixed `tkey_`).

#### Headers

- `"anthropic-version": optional string`

  The version of the Claude API you want to use.

  Read more about [versioning and the version history](https://platform.claude.com/docs/en/api/versioning?sdk=http).

- `"anthropic-beta": array of AnthropicBeta`

  This endpoint is in beta: requests must send `ce-project-tags-2026-10-09` in this header.

  - `string`

  - `"computer-use-2024-10-22"`

  - `"computer-use-2025-01-24"`

  - `"output-128k-2025-02-19"`

  - `"mcp-client-2025-04-04"`

  - `"mcp-client-2025-11-20"`

  - `"dev-full-thinking-2025-05-14"`

  - `"interleaved-thinking-2025-05-14"`

  - `"code-execution-2025-05-22"`

  - `"context-1m-2025-08-07"`

  - `"context-management-2025-06-27"`

  - `"model-context-window-exceeded-2025-08-26"`

  - `"fast-mode-2026-02-01"`

  - `"output-300k-2026-03-24"`

  - `"user-profiles-2026-03-24"`

  - `"user-profiles-2026-08-18"`

  - `"user-profiles-2026-09-04"`

  - `"advisor-tool-2026-03-01"`

  - `"managed-agents-2026-04-01"`

  - `"dreaming-2026-04-21"`

  - `"thinking-token-count-2026-05-13"`

  - `"server-side-fallback-2026-06-01"`

  - `"server-side-fallback-2026-07-01"`

  - `"fallback-credit-2026-06-01"`

  - `"fallback-credit-2026-07-01"`

  - `"agent-memory-2026-07-22"`

  - `"mid-conversation-tool-changes-2026-07-01"`

  - `"compact-2026-01-12"`

  - `"computer-use-2025-11-24"`

  - `"mcp-tunnels-2026-06-22"`

  - `"structured-outputs-2025-11-13"`

  - `"task-budgets-2026-03-13"`

  - `"thinking-display-updates-2026-08-18"`

  - `"mid-conversation-output-config-2026-07-01"`

  - `"thinking-binding-controls-2026-08-01"`

  - `"mid-conversation-system-clear-at-2026-08-21"`

  - `"compact-2026-09-04"`

  - `"inline-tools-2026-09-15"`

  - `"mcp-client-2026-09-15"`

  - `"ce-plugins-2026-09-01"`

  - `"spend-limit-reads-2026-09-26"`

  - `"telemetry-destinations-2026-08-11"`

  - `"webhooks-2026-10-07"`

  - `"admin-user-sign-out-2026-10-08"`

  - `"message-threads-2026-08-12"`

  - `"analytics-usage-cost-2026-08-24"`

  - `"experimental-claude-tag-2026-10-21"`

  - `"admin-ip-allowlist-2026-10-22"`

  - `"ce-claude-code-managed-settings-2026-10-06"`

  - `"ce-connectors-2026-09-16"`

  - `"ce-project-tags-2026-10-09"`

  - `"efs-2026-10-01"`

  - `"google-managed-data-controls-2026-09-01"`

  - `"mcp-client-2026-11-21"`

  - `"platform-efs-attestation-2026-11-05"`

  - `"resumption-2026-10-08"`

  - `"thinking-display-titles-2026-12-01"`

  - `"user-profiles-billing-2026-10-01"`

#### Body parameters

- `value: string`

  The value to add, 1 to 256 characters. A value that's already on the list, compared exactly and case-sensitively, is returned unchanged. If it's archived, it stays archived, so check `archived_at` in the response.

  minLength: 1, maxLength: 256
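
A successful response does not mean the value is active, because an archived value stays archived. This sketch adds a value and reports its state from `archived_at`. The name `add_value_and_report` is hypothetical, and the value is assumed to need no JSON escaping.

```bash
# Hypothetical helper: add a value, then print "active" or "archived".
# $1: tag key ID, $2: value
add_value_and_report() {
  # Assumption: $2 contains no quotes or backslashes that need JSON escaping.
  body=$(curl -sS --fail "https://api.anthropic.com/v1/organizations/apps/project_tag_keys/$1/values" \
      -H 'Content-Type: application/json' \
      -H 'anthropic-version: 2026-10-21' \
      -H 'anthropic-beta: ce-project-tags-2026-10-09' \
      -H "Authorization: Bearer $ANTHROPIC_API_KEY" \
      -d "{\"value\": \"$2\"}") || return 1
  # archived_at is null only while the value is active.
  if printf '%s\n' "$body" | grep -q '"archived_at": *null'; then
    echo active
  else
    echo archived
  fi
}
```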

#### Returns

- `BetaProjectTagValue object`

  One of a tag key's listed values.

  - `type: "project_tag_value"`

    Object type. Always `project_tag_value`.

    default: project_tag_value

  - `archived_at: string or null`

    RFC 3339 datetime at which the value was archived, or `null` while it is active.

    format: date-time

  - `created_at: string`

    RFC 3339 datetime at which the tag key first had this value, whether it was added to the list or set on a project.

    format: date-time

  - `project_tag_key_id: string`

    ID of the tag key the value belongs to (prefixed `tkey_`).

  - `value: string`

    The value's text. Unique within its tag key and matched exactly, including letter case.

#### Errors

Any method can also return the general [HTTP errors](https://platform.claude.com/docs/en/api/errors?sdk=http).

Each code below is the value of `error.details.error_code` in the response body.

- `cmek_key_disabled` (HTTP status 400)

  The workspace's customer-managed encryption key is disabled or revoked. Re-enable the key, then retry.

- `invalid_tag_value` (HTTP status 400)

  A tag value is invalid. A value must be a string of 1 to 256 characters with no leading or trailing whitespace, no `anthropic:` prefix in any letter case, and no control, line-break, invisible, or blank-looking characters. A project's tags also accept `null`, which removes a key's value.

- `tag_key_archived` (HTTP status 400)

  The tag key is archived. Values cannot be added to it, and a project's value for it can only be removed or sent back unchanged.

- `tag_key_not_list` (HTTP status 400)

  The tag key accepts any value, so this API does not list its values or add values to it. An owner can switch it to a list in claude.ai's settings.

- `too_many_listed_tag_values` (HTTP status 400)

  The tag key already has the maximum number of active values on its list. Archive values in claude.ai's settings first.

- `sandbox_egress_restricted` (HTTP status 403)

  The request came from a Claude sandbox with restricted network access, and such sandboxes cannot make this request. Send it from outside the sandbox, or from a sandbox with unrestricted network access.
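
Most of the `invalid_tag_value` rules can be checked before sending a request. This partial sketch uses the hypothetical name `looks_like_valid_tag_value`. It does not detect invisible or blank-looking Unicode characters, and it assumes a UTF-8 locale so that the length is counted in characters.

```bash
# Hypothetical helper: a partial client-side check of the invalid_tag_value rules.
looks_like_valid_tag_value() {
  value=$1
  # 1 to 256 characters. Assumption: a UTF-8 locale, so ${#value} counts characters.
  if [ "${#value}" -lt 1 ] || [ "${#value}" -gt 256 ]; then
    return 1
  fi
  case "$value" in
    [[:space:]]* | *[[:space:]]) return 1 ;;             # leading or trailing whitespace
    *[[:cntrl:]]*) return 1 ;;                           # control characters, including newlines
    [Aa][Nn][Tt][Hh][Rr][Oo][Pp][Ii][Cc]:*) return 1 ;;  # anthropic: prefix in any letter case
  esac
  return 0
}
```

The API remains the authority, so a value that passes this check can still be rejected.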

#### Example

```bash
curl "https://api.anthropic.com/v1/organizations/apps/project_tag_keys/$PROJECT_TAG_KEY_ID/values" \
    -H 'Content-Type: application/json' \
    -H 'anthropic-version: 2026-10-21' \
    -H 'anthropic-beta: ce-project-tags-2026-10-09' \
    -H "Authorization: Bearer $ANTHROPIC_API_KEY" \
    -d '{
          "value": "x"
        }'
```

##### Response (200)

```json
{
  "archived_at": "2019-12-27T18:11:19.117Z",
  "created_at": "2019-12-27T18:11:19.117Z",
  "project_tag_key_id": "project_tag_key_id",
  "type": "project_tag_value",
  "value": "value"
}
```

## Apps › Projects › Tags

### Get Project Tags

**GET** `/v1/organizations/apps/projects/{claude_project_id}/tags`

Retrieve a project's tags.

Not every project can have tags. See [Which projects can have tags](https://platform.claude.com/docs/en/manage-claude/project-tags?sdk=http#which-projects-can-have-tags).

**Accepted credentials:** an organization-level Admin API key with the `read:project_tags` scope.

Every request must include the beta header `anthropic-beta: ce-project-tags-2026-10-09`. The SDKs and the `ant` CLI send it for you. A request without it, or from an organization that doesn't have access to project tags, returns `404`. The Admin API for project tags is in beta for eligible Claude Enterprise organizations. See [Before you begin](https://platform.claude.com/docs/en/manage-claude/project-tags?sdk=http#before-you-begin).

#### Path parameters

- `claude_project_id: string`

  ID of the project. Treat it as an opaque string. These endpoints don't list projects. To get the ID, see [Find a project's ID](https://platform.claude.com/docs/en/manage-claude/project-tags?sdk=http#find-a-projects-id).

#### Headers

- `"anthropic-version": optional string`

  The version of the Claude API you want to use.

  Read more about [versioning and the version history](https://platform.claude.com/docs/en/api/versioning?sdk=http).

- `"anthropic-beta": array of AnthropicBeta`

  This endpoint is in beta: requests must send `ce-project-tags-2026-10-09` in this header.

  - `string`

  - `"computer-use-2024-10-22"`

  - `"computer-use-2025-01-24"`

  - `"output-128k-2025-02-19"`

  - `"mcp-client-2025-04-04"`

  - `"mcp-client-2025-11-20"`

  - `"dev-full-thinking-2025-05-14"`

  - `"interleaved-thinking-2025-05-14"`

  - `"code-execution-2025-05-22"`

  - `"context-1m-2025-08-07"`

  - `"context-management-2025-06-27"`

  - `"model-context-window-exceeded-2025-08-26"`

  - `"fast-mode-2026-02-01"`

  - `"output-300k-2026-03-24"`

  - `"user-profiles-2026-03-24"`

  - `"user-profiles-2026-08-18"`

  - `"user-profiles-2026-09-04"`

  - `"advisor-tool-2026-03-01"`

  - `"managed-agents-2026-04-01"`

  - `"dreaming-2026-04-21"`

  - `"thinking-token-count-2026-05-13"`

  - `"server-side-fallback-2026-06-01"`

  - `"server-side-fallback-2026-07-01"`

  - `"fallback-credit-2026-06-01"`

  - `"fallback-credit-2026-07-01"`

  - `"agent-memory-2026-07-22"`

  - `"mid-conversation-tool-changes-2026-07-01"`

  - `"compact-2026-01-12"`

  - `"computer-use-2025-11-24"`

  - `"mcp-tunnels-2026-06-22"`

  - `"structured-outputs-2025-11-13"`

  - `"task-budgets-2026-03-13"`

  - `"thinking-display-updates-2026-08-18"`

  - `"mid-conversation-output-config-2026-07-01"`

  - `"thinking-binding-controls-2026-08-01"`

  - `"mid-conversation-system-clear-at-2026-08-21"`

  - `"compact-2026-09-04"`

  - `"inline-tools-2026-09-15"`

  - `"mcp-client-2026-09-15"`

  - `"ce-plugins-2026-09-01"`

  - `"spend-limit-reads-2026-09-26"`

  - `"telemetry-destinations-2026-08-11"`

  - `"webhooks-2026-10-07"`

  - `"admin-user-sign-out-2026-10-08"`

  - `"message-threads-2026-08-12"`

  - `"analytics-usage-cost-2026-08-24"`

  - `"experimental-claude-tag-2026-10-21"`

  - `"admin-ip-allowlist-2026-10-22"`

  - `"ce-claude-code-managed-settings-2026-10-06"`

  - `"ce-connectors-2026-09-16"`

  - `"ce-project-tags-2026-10-09"`

  - `"efs-2026-10-01"`

  - `"google-managed-data-controls-2026-09-01"`

  - `"mcp-client-2026-11-21"`

  - `"platform-efs-attestation-2026-11-05"`

  - `"resumption-2026-10-08"`

  - `"thinking-display-titles-2026-12-01"`

  - `"user-profiles-billing-2026-10-01"`

#### Returns

- `BetaProjectTags object`

  A project's tags.

  - `type: "project_tags"`

    Object type. Always `project_tags`.

    default: project_tags

  - `claude_project_id: string`

    The project's ID. Treat it as an opaque string.

  - `tags: map[string]`

    The project's tags. Each name is a tag key's `key`, and each value is the project's value for that key. Archived keys are included. A key with no value is absent, and the object is empty when the project has no tags.
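
Because a key with no value is absent from `tags`, a lookup has to handle a missing key. This rough sketch uses the hypothetical name `project_tag_value` and assumes simple keys and values: no braces, quotes, slashes in the key, or regular-expression metacharacters in the key.

```bash
# Hypothetical helper: read a project tags response on stdin and print one key's value.
# Prints nothing when the project has no value for the key.
# $1: the tag key's key
project_tag_value() {
  # Assumption: keys and values are simple enough to match with sed.
  # Join the lines, keep the contents of the tags object, then pick out the key.
  tr -d '\n' |
    sed -n 's/.*"tags": *{\([^}]*\)}.*/\1/p' |
    sed -n "s/.*\"$1\": *\"\([^\"]*\)\".*/\1/p"
}
```

For arbitrary keys and values, a JSON parser such as `jq` is the safer choice.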

#### Errors

Any method can also return the general [HTTP errors](https://platform.claude.com/docs/en/api/errors?sdk=http).

Each code below is the value of `error.details.error_code` in the response body.

- `cmek_key_disabled` (HTTP status 400)

  The workspace's customer-managed encryption key is disabled or revoked. Re-enable the key, then retry.

- `sandbox_egress_restricted` (HTTP status 403)

  The request came from a Claude sandbox with restricted network access, and such sandboxes cannot make this request. Send it from outside the sandbox, or from a sandbox with unrestricted network access.

#### Example

```bash
curl "https://api.anthropic.com/v1/organizations/apps/projects/$CLAUDE_PROJECT_ID/tags" \
    -H 'anthropic-version: 2026-10-21' \
    -H 'anthropic-beta: ce-project-tags-2026-10-09' \
    -H "Authorization: Bearer $ANTHROPIC_API_KEY"
```

##### Response (200)

```json
{
  "claude_project_id": "claude_project_id",
  "tags": {
    "foo": "string"
  },
  "type": "project_tags"
}
```

### Update Project Tags

**POST** `/v1/organizations/apps/projects/{claude_project_id}/tags`

Set or remove a project's tags, merging the changes into its existing tags. Values for keys you don't name are kept.

Not every project can have tags. See [Which projects can have tags](https://platform.claude.com/docs/en/manage-claude/project-tags?sdk=http#which-projects-can-have-tags).

If you set a tag using an upgraded project's classic ID, the tag stays on the classic project and doesn't reach the upgraded project.

On the project named in the request, either all of the changes apply or none do. A project can have values for at most 16 tag keys, archived keys included. The limit applies to the merged result, so one request can remove a tag and add another even when the project is at the limit.
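
To check an update against the 16-key limit, count the keys that remain after the merge. This sketch uses the hypothetical name `tag_count_after_update` and assumes key names contain no whitespace or glob characters.

```bash
# Hypothetical helper: count the tag keys a project would have after an update.
# $1: current keys (archived included), $2: keys being set, $3: keys being removed
# Assumption: each argument is a space-separated list of names without glob characters.
tag_count_after_update() {
  count=0
  # Setting a key the project already has replaces its value, so count each name once.
  for key in $(printf '%s\n' $1 $2 | LC_ALL=C sort -u); do
    case " $3 " in
      *" $key "*) ;;                 # removed by this update
      *) count=$((count + 1)) ;;
    esac
  done
  echo "$count"
}
```

For a project with 16 keys, adding one new key gives 17 and exceeds the limit, while adding one and removing another in the same request gives 16.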

**Accepted credentials:** an organization-level Admin API key with the `write:project_tags` scope.

Every request must include the beta header `anthropic-beta: ce-project-tags-2026-10-09`. The SDKs and the `ant` CLI send it for you. A request without it, or from an organization that doesn't have access to project tags, returns `404`. The Admin API for project tags is in beta for eligible Claude Enterprise organizations. See [Before you begin](https://platform.claude.com/docs/en/manage-claude/project-tags?sdk=http#before-you-begin).

A write that returns `503` may still have been applied. Retrying it is safe.

#### Path parameters

- `claude_project_id: string`

  ID of the project. Treat it as an opaque string. These endpoints don't list projects. To get the ID, see [Find a project's ID](https://platform.claude.com/docs/en/manage-claude/project-tags?sdk=http#find-a-projects-id).

#### Headers

- `"anthropic-version": optional string`

  The version of the Claude API you want to use.

  Read more about [versioning and the version history](https://platform.claude.com/docs/en/api/versioning?sdk=http).

- `"anthropic-beta": array of AnthropicBeta`

  This endpoint is in beta: requests must send `ce-project-tags-2026-10-09` in this header.

  - `string`

  - `"computer-use-2024-10-22"`

  - `"computer-use-2025-01-24"`

  - `"output-128k-2025-02-19"`

  - `"mcp-client-2025-04-04"`

  - `"mcp-client-2025-11-20"`

  - `"dev-full-thinking-2025-05-14"`

  - `"interleaved-thinking-2025-05-14"`

  - `"code-execution-2025-05-22"`

  - `"context-1m-2025-08-07"`

  - `"context-management-2025-06-27"`

  - `"model-context-window-exceeded-2025-08-26"`

  - `"fast-mode-2026-02-01"`

  - `"output-300k-2026-03-24"`

  - `"user-profiles-2026-03-24"`

  - `"user-profiles-2026-08-18"`

  - `"user-profiles-2026-09-04"`

  - `"advisor-tool-2026-03-01"`

  - `"managed-agents-2026-04-01"`

  - `"dreaming-2026-04-21"`

  - `"thinking-token-count-2026-05-13"`

  - `"server-side-fallback-2026-06-01"`

  - `"server-side-fallback-2026-07-01"`

  - `"fallback-credit-2026-06-01"`

  - `"fallback-credit-2026-07-01"`

  - `"agent-memory-2026-07-22"`

  - `"mid-conversation-tool-changes-2026-07-01"`

  - `"compact-2026-01-12"`

  - `"computer-use-2025-11-24"`

  - `"mcp-tunnels-2026-06-22"`

  - `"structured-outputs-2025-11-13"`

  - `"task-budgets-2026-03-13"`

  - `"thinking-display-updates-2026-08-18"`

  - `"mid-conversation-output-config-2026-07-01"`

  - `"thinking-binding-controls-2026-08-01"`

  - `"mid-conversation-system-clear-at-2026-08-21"`

  - `"compact-2026-09-04"`

  - `"inline-tools-2026-09-15"`

  - `"mcp-client-2026-09-15"`

  - `"ce-plugins-2026-09-01"`

  - `"spend-limit-reads-2026-09-26"`

  - `"telemetry-destinations-2026-08-11"`

  - `"webhooks-2026-10-07"`

  - `"admin-user-sign-out-2026-10-08"`

  - `"message-threads-2026-08-12"`

  - `"analytics-usage-cost-2026-08-24"`

  - `"experimental-claude-tag-2026-10-21"`

  - `"admin-ip-allowlist-2026-10-22"`

  - `"ce-claude-code-managed-settings-2026-10-06"`

  - `"ce-connectors-2026-09-16"`

  - `"ce-project-tags-2026-10-09"`

  - `"efs-2026-10-01"`

  - `"google-managed-data-controls-2026-09-01"`

  - `"mcp-client-2026-11-21"`

  - `"platform-efs-attestation-2026-11-05"`

  - `"resumption-2026-10-08"`

  - `"thinking-display-titles-2026-12-01"`

  - `"user-profiles-billing-2026-10-01"`

#### Body parameters

- `tags: map[string]`

  Changes to merge into the project's tags, for at most 64 tag keys per request. Each name must match a tag key's `key` exactly, including letter case. A string of 1 to 256 characters sets or replaces the tag key's value, and `null` removes it. Tag keys that you don't name keep their values, and `{}` changes nothing.
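
The merge rules above can be sketched as a small body builder, where `key=value` sets a value and a bare `key` sends `null`. The `json_string` and `tags_body` helpers, that argument syntax, and the `team` and `cost_center` keys are hypothetical. The sketch assumes key names contain no `=`, and it escapes only backslashes and double quotes.

```bash
# Hypothetical helper: quote $1 as a JSON string.
# Assumption: the input has no control characters, so only \ and " are escaped.
json_string() {
  printf '"%s"' "$(printf '%s' "$1" | sed 's/\\/\\\\/g; s/"/\\"/g')"
}

# Hypothetical helper: tags_body [key=value | key]...
# Assumption: key names contain no "=".
tags_body() {
  sep=''
  printf '{"tags":{'
  for change in "$@"; do
    case $change in
      *=*) key=${change%%=*}; value=$(json_string "${change#*=}") ;;  # set or replace
      *)   key=$change;       value=null ;;                           # remove
    esac
    printf '%s%s:%s' "$sep" "$(json_string "$key")" "$value"
    sep=','
  done
  printf '}}\n'
}

tags_body team=search cost_center  # {"tags":{"team":"search","cost_center":null}}
tags_body                          # {"tags":{}}
```

Passing the output to curl as `-d "$(tags_body team=search cost_center)"` would set `team`, remove `cost_center`, and leave every other tag unchanged.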

#### Returns

- `BetaProjectTags object`

  A project's tags.

  - `type: "project_tags"`

    Object type. Always `project_tags`.

    default: project_tags

  - `claude_project_id: string`

    The project's ID. Treat it as an opaque string.

  - `tags: map[string]`

    The project's tags. Each name is a tag key's `key`, and each value is the project's value for that key. Archived keys are included. A key with no value is absent, and the object is empty when the project has no tags.

#### Errors

Any method can also return the general [HTTP errors](https://platform.claude.com/docs/en/api/errors?sdk=http).

Each code below is the value of `error.details.error_code` in the response body.

- `cmek_key_disabled` (HTTP status 400)

  The workspace's customer-managed encryption key is disabled or revoked. Re-enable the key, then retry.

- `invalid_tag_value` (HTTP status 400)

  A tag value is invalid. A value must be a string of 1 to 256 characters with no leading or trailing whitespace, no `anthropic:` prefix in any letter case, and no control, line-break, invisible, or blank-looking characters. A project's tags also accept `null`, which removes a key's value.

- `tag_key_archived` (HTTP status 400)

  The tag key is archived. Values cannot be added to it, and a project's value for it can only be removed or sent back unchanged.

- `tag_value_archived` (HTTP status 400)

  The tag key accepts any value except the archived values on its list, and the value you sent is archived. Only a project that already has this value can keep it. Use another value.

- `tag_value_not_on_list` (HTTP status 400)

  The tag key accepts only the active values on its list, or the value the project already has. Add the value to the list first. If the value is archived, make it active again in claude.ai's settings.

- `too_many_unlisted_tag_values` (HTTP status 400)

  The tag key accepts any value but has reached its limit of distinct values that are not on its list. Use a value it has had before, use another tag key, or have an owner switch it to a list in claude.ai's settings and add the value to the list.

- `unknown_tag_key` (HTTP status 400)

  A key in `tags` does not exactly match the name of one of the organization's tag keys (case-sensitive).

- `sandbox_egress_restricted` (HTTP status 403)

  The request came from a Claude sandbox with restricted network access, and such sandboxes can't make this request. Send it from outside the sandbox, or from a sandbox with unrestricted network access.
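
A client might handle these codes in two places: a local check before sending a value, and a lookup on `error_code` after a failure. In this sketch, all three helpers are hypothetical, and the sample body is trimmed to the documented `error.details.error_code` path. The local check is partial: it doesn't detect invisible or blank-looking Unicode characters, and its length count depends on the shell's locale.

```bash
# Hypothetical, partial pre-check of the invalid_tag_value rules.
# Assumption: a UTF-8 locale, so ${#1} counts characters rather than bytes.
looks_like_valid_tag_value() {
  [ "${#1}" -ge 1 ] && [ "${#1}" -le 256 ] || return 1
  case $1 in
    [[:space:]]* | *[[:space:]]) return 1 ;;             # leading or trailing whitespace
    *[[:cntrl:]]*) return 1 ;;                           # control characters, line breaks
    [Aa][Nn][Tt][Hh][Rr][Oo][Pp][Ii][Cc]:*) return 1 ;;  # anthropic: prefix, any case
  esac
  return 0
}

# Hypothetical helper: read a response body on stdin and print its error_code.
# Assumption: the field name and its value are on one line.
error_code_of() {
  sed -n 's/.*"error_code"[[:space:]]*:[[:space:]]*"\([^"]*\)".*/\1/p'
}

# Hypothetical helper: print a short next step for a documented code.
next_step() {
  case $1 in
    cmek_key_disabled)            echo 're-enable the encryption key, then retry' ;;
    invalid_tag_value)            echo 'fix the value format' ;;
    tag_key_archived)             echo 'remove the value or send it unchanged' ;;
    tag_value_archived)           echo 'use another value' ;;
    tag_value_not_on_list)        echo 'add the value to the list first' ;;
    too_many_unlisted_tag_values) echo 'reuse a previous value or another key' ;;
    unknown_tag_key)              echo 'check the key name and letter case' ;;
    sandbox_egress_restricted)    echo 'send from outside the restricted sandbox' ;;
    *)                            echo 'see the general HTTP errors' ;;
  esac
}

# Sample body, trimmed to the documented path; other fields are omitted.
body='{"error":{"details":{"error_code":"unknown_tag_key"}}}'
next_step "$(printf '%s\n' "$body" | error_code_of)"  # check the key name and letter case
```

If `jq` is available, `jq -r '.error.details.error_code'` is a more robust way to read the code than the `sed` shortcut.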

#### Example

```bash
curl "https://api.anthropic.com/v1/organizations/apps/projects/$CLAUDE_PROJECT_ID/tags" \
    -H 'Content-Type: application/json' \
    -H 'anthropic-version: 2026-10-21' \
    -H 'anthropic-beta: ce-project-tags-2026-10-09' \
    -H "Authorization: Bearer $ANTHROPIC_API_KEY" \
    -d '{
          "tags": {
            "foo": "x"
          }
        }'
```

##### Response (200)

```json
{
  "claude_project_id": "claude_project_id",
  "tags": {
    "foo": "string"
  },
  "type": "project_tags"
}
```