---
title: Archive a Credential
url: https://platform.claude.com/docs/en/api/beta/vaults/credentials/archive
---

# Archive a Credential

**POST** `/v1/vaults/{vault_id}/credentials/{credential_id}/archive`

Archives the specified credential in a vault and returns the credential object.

## Path parameters

- `vault_id: string`

  Identifier of the vault containing the credential.

- `credential_id: string`

  Unique identifier of the credential to archive.
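
A minimal sketch of how the two path parameters fill the request path. The helper name `archive_path` is hypothetical, and the sketch assumes the IDs need no URL encoding, as with the `vlt_` and `vcrd_` IDs in the sample response.

```bash
# Hypothetical helper: print the archive path for a vault ID and a credential ID.
# Assumption: the IDs contain only URL-safe characters.
archive_path() {
  # Reject empty IDs, which would produce /v1/vaults//credentials//archive.
  if [ -z "${1:-}" ] || [ -z "${2:-}" ]; then
    echo "usage: archive_path VAULT_ID CREDENTIAL_ID" >&2
    return 1
  fi
  printf '/v1/vaults/%s/credentials/%s/archive\n' "$1" "$2"
}

archive_path vlt_011CZkZDLs7fYzm1hXNPeRjv vcrd_011CZkZEMt8gZan2iYPQfSkw
# /v1/vaults/vlt_011CZkZDLs7fYzm1hXNPeRjv/credentials/vcrd_011CZkZEMt8gZan2iYPQfSkw/archive
```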

## Headers

- `"anthropic-version": optional string`

  The version of the Claude API you want to use.

  Read more about [versioning and our version history](https://platform.claude.com/docs/en/api/versioning?sdk=http).

- `"anthropic-beta": optional array of AnthropicBeta`

  Although the header is typed as optional, this endpoint is in beta, so requests must include `managed-agents-2026-04-01` in it.

  - `string`

  - `"computer-use-2024-10-22"`

  - `"computer-use-2025-01-24"`

  - `"output-128k-2025-02-19"`

  - `"mcp-client-2025-04-04"`

  - `"mcp-client-2025-11-20"`

  - `"dev-full-thinking-2025-05-14"`

  - `"interleaved-thinking-2025-05-14"`

  - `"code-execution-2025-05-22"`

  - `"context-1m-2025-08-07"`

  - `"context-management-2025-06-27"`

  - `"model-context-window-exceeded-2025-08-26"`

  - `"fast-mode-2026-02-01"`

  - `"output-300k-2026-03-24"`

  - `"user-profiles-2026-03-24"`

  - `"user-profiles-2026-08-18"`

  - `"user-profiles-2026-09-04"`

  - `"advisor-tool-2026-03-01"`

  - `"managed-agents-2026-04-01"`

  - `"dreaming-2026-04-21"`

  - `"thinking-token-count-2026-05-13"`

  - `"server-side-fallback-2026-06-01"`

  - `"server-side-fallback-2026-07-01"`

  - `"fallback-credit-2026-06-01"`

  - `"fallback-credit-2026-07-01"`

  - `"agent-memory-2026-07-22"`

  - `"mid-conversation-tool-changes-2026-07-01"`

  - `"compact-2026-01-12"`

  - `"computer-use-2025-11-24"`

  - `"mcp-tunnels-2026-06-22"`

  - `"structured-outputs-2025-11-13"`

  - `"task-budgets-2026-03-13"`

  - `"thinking-display-updates-2026-08-18"`

  - `"mid-conversation-output-config-2026-07-01"`

  - `"thinking-binding-controls-2026-08-01"`

  - `"mid-conversation-system-clear-at-2026-08-21"`

  - `"compact-2026-09-04"`

  - `"inline-tools-2026-09-15"`

  - `"mcp-client-2026-09-15"`

  - `"ce-plugins-2026-09-01"`

  - `"spend-limit-reads-2026-09-26"`

  - `"telemetry-destinations-2026-08-11"`

  - `"webhooks-2026-10-07"`

  - `"admin-user-sign-out-2026-10-08"`

  - `"message-threads-2026-08-12"`

  - `"analytics-usage-cost-2026-08-24"`

  - `"experimental-claude-tag-2026-10-21"`

  - `"admin-ip-allowlist-2026-10-22"`

  - `"ce-claude-code-managed-settings-2026-10-06"`

  - `"ce-connectors-2026-09-16"`

  - `"ce-project-tags-2026-10-09"`

  - `"efs-2026-10-01"`

  - `"google-managed-data-controls-2026-09-01"`

  - `"mcp-client-2026-11-21"`

  - `"platform-efs-attestation-2026-11-05"`

  - `"resumption-2026-10-08"`

  - `"thinking-display-titles-2026-12-01"`

  - `"user-profiles-billing-2026-10-01"`

- `"anthropic-workspace-id": optional string`

  Optional header to select the Workspace for this request. The value is a Workspace ID (for example, `wrkspc_011CZkZaBF1tNoB5wlCeusgy`).

  Needed only when the credential that authenticates the request can act on more than one Workspace. If that credential belongs to a specific Workspace, you may omit the header; if you send it, the value must match that Workspace.
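
The header rules above can be sketched as a small function that always emits the beta header and adds the Workspace header only when an ID is given. The name `archive_headers` is hypothetical, the version value is copied from the examples on this page, and authentication headers are left out because they differ by platform.

```bash
# Hypothetical helper: print one request header per line.
# Usage: archive_headers [WORKSPACE_ID]
archive_headers() {
  echo 'anthropic-version: 2026-10-21'
  # Required while the endpoint is in beta.
  echo 'anthropic-beta: managed-agents-2026-04-01'
  # Emitted only when the caller selects a Workspace.
  if [ -n "${1:-}" ]; then
    echo "anthropic-workspace-id: $1"
  fi
}

archive_headers wrkspc_011CZkZaBF1tNoB5wlCeusgy
# anthropic-version: 2026-10-21
# anthropic-beta: managed-agents-2026-04-01
# anthropic-workspace-id: wrkspc_011CZkZaBF1tNoB5wlCeusgy
```

The one-header-per-line output can be saved to a file and passed with `-H @filename`, which curl supports from version 7.55.0.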

## Returns

- `BetaManagedAgentsCredential object`

  A credential stored in a vault. Sensitive fields are never returned in responses.

  - `type: "vault_credential"`

  - `id: string`

    The unique ID of the credential (`vcrd_...`).

  - `archived_at: string or null`

    When the credential was archived. Null if not archived.

    format: date-time

  - `auth: BetaManagedAgentsMCPOAuthAuthResponse or BetaManagedAgentsStaticBearerAuthResponse or BetaManagedAgentsEnvironmentVariableAuthResponse`

    Authentication configuration for this credential.

    - `BetaManagedAgentsMCPOAuthAuthResponse object`

      OAuth credential details for an MCP server.

      - `type: "mcp_oauth"`

      - `mcp_server_url: string`

        URL of the MCP server this credential authenticates against.

      - `expires_at: optional string or null`

        When the credential's access token expires, in RFC 3339 format. Absent if the expiry isn't known.

        format: date-time

      - `refresh: optional BetaManagedAgentsMCPOAuthRefreshResponse or null`

        Refresh token configuration, if the credential supports token refresh.

        - `client_id: string`

          The OAuth client ID used when refreshing the access token.

        - `token_endpoint: string`

          Token endpoint URL used to refresh the access token.

        - `token_endpoint_auth: BetaManagedAgentsTokenEndpointAuthNoneResponse or BetaManagedAgentsTokenEndpointAuthBasicResponse or BetaManagedAgentsTokenEndpointAuthPostResponse`

          How the client authenticates to the token endpoint.

          - `BetaManagedAgentsTokenEndpointAuthNoneResponse object`

            Token endpoint requires no client authentication.

            - `type: "none"`

          - `BetaManagedAgentsTokenEndpointAuthBasicResponse object`

            Token endpoint uses HTTP Basic authentication with client credentials.

            - `type: "client_secret_basic"`

          - `BetaManagedAgentsTokenEndpointAuthPostResponse object`

            Token endpoint uses POST body authentication with client credentials.

            - `type: "client_secret_post"`

        - `resource: optional string or null`

          OAuth resource indicator.

        - `scope: optional string or null`

          OAuth scope for the refresh request.

    - `BetaManagedAgentsStaticBearerAuthResponse object`

      Static bearer token credential details for an MCP server.

      - `type: "static_bearer"`

      - `mcp_server_url: string`

        URL of the MCP server this credential authenticates against.

    - `BetaManagedAgentsEnvironmentVariableAuthResponse object`

      Environment variable credential details. The secret value is never returned.

      - `type: "environment_variable"`

      - `injection_location: BetaManagedAgentsInjectionLocationResponse`

        Where in the outbound request the secret value is substituted.

        - `body: boolean`

          Whether the placeholder is substituted in the request body.

        - `header: boolean`

          Whether the placeholder is substituted in request header values.

      - `networking: BetaManagedAgentsUnrestrictedCredentialNetworkingResponse or BetaManagedAgentsLimitedCredentialNetworkingResponse`

        Outbound hosts for which the secret value is substituted.

        - `BetaManagedAgentsUnrestrictedCredentialNetworkingResponse object`

          The secret is substituted on any host the session's Environment network policy permits egress to.

          - `type: "unrestricted"`

        - `BetaManagedAgentsLimitedCredentialNetworkingResponse object`

          The secret is substituted only on requests to the listed hosts.

          - `type: "limited"`

          - `allowed_hosts: array of string`

            Destination hosts for which the credential's secret is substituted into outbound requests.

            An entry without a wildcard must match the request host exactly. A wildcard entry such as `*.example.com` matches any subdomain of `example.com` but not `example.com` itself.

      - `secret_name: string`

        Name of the environment variable.

  - `created_at: string`

    When the credential was created, in RFC 3339 format.

    format: date-time

  - `metadata: map[string]`

    Arbitrary key-value metadata attached to the credential.

  - `updated_at: string`

    When the credential was last updated, in RFC 3339 format.

    format: date-time

  - `vault_id: string`

    Identifier of the vault this credential belongs to.

  - `display_name: optional string or null`

    Human-readable name for the credential.
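
The `allowed_hosts` matching rule for `limited` networking can be sketched as follows. This illustrates the rule as described above and is not the service's implementation: the name `host_allowed` is hypothetical.

```bash
# Hypothetical helper: succeed if HOST matches one of the allowed_hosts entries.
# Usage: host_allowed HOST ENTRY...
host_allowed() {
  local host entry suffix
  host=$1
  shift
  for entry in "$@"; do
    case $entry in
      '*.'*)
        # Drop the leading "*", keeping the dot: ".example.com".
        suffix=${entry#?}
        # Require at least one character before the dotted suffix.
        case $host in
          ?*"$suffix") return 0 ;;
        esac
        ;;
      *)
        # Entries without a wildcard must equal the host exactly.
        if [ "$host" = "$entry" ]; then
          return 0
        fi
        ;;
    esac
  done
  return 1
}

host_allowed api.example.com '*.example.com' && echo allowed  # allowed
host_allowed example.com '*.example.com' || echo denied       # denied
```

Keeping the leading dot in the suffix is what stops `*.example.com` from matching both `example.com` and unrelated hosts such as `badexample.com`.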

## Example

```bash
curl "https://api.anthropic.com/v1/vaults/$VAULT_ID/credentials/$CREDENTIAL_ID/archive" \
    -X POST \
    -H 'Content-Length: 0' \
    -H 'anthropic-version: 2026-10-21' \
    -H 'anthropic-beta: managed-agents-2026-04-01' \
    -H "Authorization: Bearer $ANTHROPIC_API_KEY"
```

### Response (200)

```json
{
  "id": "vcrd_011CZkZEMt8gZan2iYPQfSkw",
  "archived_at": null,
  "auth": {
    "mcp_server_url": "https://example-server.modelcontextprotocol.io/sse",
    "type": "static_bearer"
  },
  "created_at": "2026-03-15T10:00:00Z",
  "metadata": {
    "environment": "production"
  },
  "type": "vault_credential",
  "updated_at": "2026-03-15T10:00:00Z",
  "vault_id": "vlt_011CZkZDLs7fYzm1hXNPeRjv",
  "display_name": "Example credential"
}
```
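
Because `auth` is a union keyed on `type`, a client has to branch on that field before reading variant-specific values. A minimal sketch, assuming `jq` is installed; the name `summarize_credential` and the output layout are hypothetical.

```bash
# Hypothetical helper: read a credential object on stdin and print a one-line summary.
# Assumption: jq is available on PATH.
summarize_credential() {
  # environment_variable auth has secret_name; the two MCP variants have mcp_server_url.
  # The // operator supplies a fallback when archived_at is null.
  jq -r '
    (.auth | if .type == "environment_variable" then .secret_name else .mcp_server_url end) as $target
    | [.id, .auth.type, $target, (.archived_at // "not archived")]
    | join(" ")
  '
}
```

Piping the output of the `curl` request into `summarize_credential` prints the credential ID, auth type, target, and archive time separated by spaces.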

## Example (Claude Platform on AWS)

```bash
curl "https://aws-external-anthropic.$AWS_REGION.api.aws/v1/vaults/$VAULT_ID/credentials/$CREDENTIAL_ID/archive" \
    -X POST \
    -H 'anthropic-version: 2026-10-21' \
    -H 'anthropic-beta: managed-agents-2026-04-01' \
    --aws-sigv4 "aws:amz:$AWS_REGION:aws-external-anthropic" \
    --user "$AWS_ACCESS_KEY_ID:$AWS_SECRET_ACCESS_KEY" \
    -H "x-amz-security-token: $AWS_SESSION_TOKEN" \
    -H "anthropic-workspace-id: $ANTHROPIC_AWS_WORKSPACE_ID"
```

## Example (Google Cloud, Anthropic managed)

```bash
curl "https://claude.googleapis.com/v1/projects/$ANTHROPIC_GOOGLE_CLOUD_PROJECT/locations/global/workspaces/$ANTHROPIC_GOOGLE_CLOUD_WORKSPACE_ID/invoke/v1/vaults/$VAULT_ID/credentials/$CREDENTIAL_ID/archive" \
    -X POST \
    -H 'Content-Length: 0' \
    -H 'anthropic-version: 2026-10-21' \
    -H 'anthropic-beta: managed-agents-2026-04-01' \
    -H "Authorization: Bearer $(gcloud auth application-default print-access-token)"
```
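
All three request examples share the same endpoint path and place a different base URL in front of it. A minimal sketch of that split, reusing the environment variables from the examples; the name `archive_url` and the labels `api`, `aws`, and `gcp` are hypothetical.

```bash
# Hypothetical helper: print the full archive URL for a platform.
# The labels api, aws, and gcp are illustrative, not part of the API.
archive_url() {
  local base
  case ${1:-} in
    api) base="https://api.anthropic.com" ;;
    aws) base="https://aws-external-anthropic.$AWS_REGION.api.aws" ;;
    gcp) base="https://claude.googleapis.com/v1/projects/$ANTHROPIC_GOOGLE_CLOUD_PROJECT/locations/global/workspaces/$ANTHROPIC_GOOGLE_CLOUD_WORKSPACE_ID/invoke" ;;
    *)
      echo "usage: archive_url api|aws|gcp" >&2
      return 1
      ;;
  esac
  # The endpoint path is identical on every platform.
  printf '%s/v1/vaults/%s/credentials/%s/archive\n' "$base" "$VAULT_ID" "$CREDENTIAL_ID"
}
```

The function builds only the URL; each platform still needs its own authentication flags and headers.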