---
title: Archive a Dream
url: https://platform.claude.com/docs/en/api/beta/dreams/archive
---

# Archive a Dream

**POST** `/v1/dreams/{dream_id}/archive`

Hide a `completed`, `failed`, or `canceled` dream from the default list of dreams.

Archiving a `pending` or `running` dream returns a 400 error, so cancel it first. Archiving an archived dream returns it unchanged. An archived dream can still be fetched by ID. Archiving can't be undone.

See the [Dreams guide](https://platform.claude.com/docs/en/managed-agents/dreams?sdk=http#archive-a-dream) to learn more about archiving dreams.
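
These rules amount to a small decision on the dream's `status` and `archived_at` fields. A minimal sketch of that decision, assuming you have already fetched both values; the `archive_action` helper and its output words are hypothetical and not part of the API.

```bash
# archive_action is a hypothetical helper, not part of the API.
# Usage: archive_action STATUS [ARCHIVED_AT]
# Prints "skip", "archive", or "cancel-first".
archive_action() {
  dream_status=$1
  archived_at=${2:-null}

  # Archiving an archived dream returns it unchanged, so the call can be skipped.
  if [ "$archived_at" != "null" ]; then
    echo skip
    return 0
  fi

  case $dream_status in
    # Final statuses can be archived.
    completed|failed|canceled) echo archive ;;
    # These statuses make the archive request return a 400 error.
    pending|running) echo cancel-first ;;
    # Fail on anything unrecognized, because archiving can't be undone.
    *) echo "unknown status: $dream_status" >&2; return 1 ;;
  esac
}
```

For example, `archive_action running` prints `cancel-first`.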

## Path parameters

- `dream_id: string`

  The ID of the dream to archive (`drm_...`).
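
Memory stores and sessions have IDs with other prefixes (`memstore_...`, `sesn_...`), so a prefix check can catch a mixed-up ID before the request is sent. A minimal sketch, assuming the `https://api.anthropic.com` host from the Example section; `archive_url` is a hypothetical helper that checks only the prefix, not whether the dream exists.

```bash
# archive_url is a hypothetical helper, not part of the API.
# Usage: archive_url DREAM_ID
archive_url() {
  case $1 in
    # Accept "drm_" followed by at least one character.
    drm_?*) printf 'https://api.anthropic.com/v1/dreams/%s/archive\n' "$1" ;;
    # Reject empty values and IDs with any other prefix.
    *) echo "not a dream ID: $1" >&2; return 1 ;;
  esac
}
```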

## Headers

- `"anthropic-version": optional string`

  The version of the Claude API you want to use.

  Read more in the [versioning guide and version history](https://platform.claude.com/docs/en/api/versioning?sdk=http).

- `"anthropic-beta": optional array of AnthropicBeta`

  This endpoint is in beta: requests must send `dreaming-2026-04-21` in this header.

  - `string`

  - `"computer-use-2024-10-22"`

  - `"computer-use-2025-01-24"`

  - `"output-128k-2025-02-19"`

  - `"mcp-client-2025-04-04"`

  - `"mcp-client-2025-11-20"`

  - `"dev-full-thinking-2025-05-14"`

  - `"interleaved-thinking-2025-05-14"`

  - `"code-execution-2025-05-22"`

  - `"context-1m-2025-08-07"`

  - `"context-management-2025-06-27"`

  - `"model-context-window-exceeded-2025-08-26"`

  - `"fast-mode-2026-02-01"`

  - `"output-300k-2026-03-24"`

  - `"user-profiles-2026-03-24"`

  - `"user-profiles-2026-08-18"`

  - `"user-profiles-2026-09-04"`

  - `"advisor-tool-2026-03-01"`

  - `"managed-agents-2026-04-01"`

  - `"dreaming-2026-04-21"`

  - `"thinking-token-count-2026-05-13"`

  - `"server-side-fallback-2026-06-01"`

  - `"server-side-fallback-2026-07-01"`

  - `"fallback-credit-2026-06-01"`

  - `"fallback-credit-2026-07-01"`

  - `"agent-memory-2026-07-22"`

  - `"mid-conversation-tool-changes-2026-07-01"`

  - `"compact-2026-01-12"`

  - `"computer-use-2025-11-24"`

  - `"mcp-tunnels-2026-06-22"`

  - `"structured-outputs-2025-11-13"`

  - `"task-budgets-2026-03-13"`

  - `"thinking-display-updates-2026-08-18"`

  - `"mid-conversation-output-config-2026-07-01"`

  - `"thinking-binding-controls-2026-08-01"`

  - `"mid-conversation-system-clear-at-2026-08-21"`

  - `"compact-2026-09-04"`

  - `"inline-tools-2026-09-15"`

  - `"mcp-client-2026-09-15"`

  - `"ce-plugins-2026-09-01"`

  - `"spend-limit-reads-2026-09-26"`

  - `"telemetry-destinations-2026-08-11"`

  - `"webhooks-2026-10-07"`

  - `"admin-user-sign-out-2026-10-08"`

  - `"message-threads-2026-08-12"`

  - `"analytics-usage-cost-2026-08-24"`

  - `"experimental-claude-tag-2026-10-21"`

  - `"admin-ip-allowlist-2026-10-22"`

  - `"ce-claude-code-managed-settings-2026-10-06"`

  - `"ce-connectors-2026-09-16"`

  - `"ce-project-tags-2026-10-09"`

  - `"efs-2026-10-01"`

  - `"google-managed-data-controls-2026-09-01"`

  - `"mcp-client-2026-11-21"`

  - `"platform-efs-attestation-2026-11-05"`

  - `"resumption-2026-10-08"`

  - `"thinking-display-titles-2026-12-01"`

  - `"user-profiles-billing-2026-10-01"`

- `"anthropic-workspace-id": optional string`

  Selects the Workspace for this request. The value is a Workspace ID (for example, `wrkspc_011CZkZaBF1tNoB5wlCeusgy`).

  This header is needed only for credentials that can act on more than one Workspace. A credential that belongs to a specific Workspace may omit it; if it is sent, it must match that Workspace.
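
One way to apply these header rules is to always send the beta value and add the Workspace header only when a Workspace ID is set. A minimal sketch that reuses the version and authorization headers from the Example section; the `archive_dream` function and the `ANTHROPIC_WORKSPACE_ID` variable are hypothetical names.

```bash
# archive_dream is a hypothetical helper, not part of the API.
# Usage: archive_dream DREAM_ID
archive_dream() {
  dream_id=$1

  # Collect the curl arguments in the positional parameters.
  # The beta header is required for this endpoint.
  set -- -X POST \
    -H 'Content-Length: 0' \
    -H 'anthropic-version: 2026-10-21' \
    -H 'anthropic-beta: dreaming-2026-04-21' \
    -H "Authorization: Bearer $ANTHROPIC_API_KEY"

  # Assumption: ANTHROPIC_WORKSPACE_ID is set only for credentials
  # that can act on more than one Workspace.
  if [ -n "${ANTHROPIC_WORKSPACE_ID:-}" ]; then
    set -- "$@" -H "anthropic-workspace-id: $ANTHROPIC_WORKSPACE_ID"
  fi

  curl -sS "$@" "https://api.anthropic.com/v1/dreams/$dream_id/archive"
}
```

Building the argument list with `set --` keeps each header as a single argument even though the values contain spaces.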

## Returns

- `BetaDream object`

  An asynchronous job that reads a memory store and past sessions, then writes a reorganized version of that memory store.

  By default the dream writes its result to a new memory store and doesn't change the input memory store. With `output_behavior` set to `update_existing`, it writes its result into the input memory store instead.

  The Dreams API is in research preview: the request and response shapes are volatile and may change without the deprecation period that applies to stable endpoints.

  See the [Dreams guide](https://platform.claude.com/docs/en/managed-agents/dreams?sdk=http#how-it-works) for what a dream reads and produces.

  - `type: "dream"`

  - `id: string`

    The unique ID of the dream (`drm_...`).

  - `archived_at: string or null`

    When the dream was archived, in RFC 3339 format, or `null` if it hasn't been archived.

    format: date-time

  - `created_at: string`

    When the dream was created, in RFC 3339 format.

    Lists of dreams are sorted by this time, newest first.

    format: date-time

  - `ended_at: string or null`

    When the dream reached `completed`, `failed`, or `canceled`, in RFC 3339 format, or `null` if it is still `pending` or `running`.

    format: date-time

  - `error: BetaDreamErrorObject or null`

    Why the dream failed, or `null` if `status` isn't `failed`.

    - `type: string`

      A code for why the dream failed, such as `timeout` or `internal_error`.

      The [Dreams guide](https://platform.claude.com/docs/en/managed-agents/dreams?sdk=http#errors) lists common error codes and when they occur.

    - `message: string`

      A human-readable explanation of why the dream failed.

  - `inputs: array of BetaDreamInput`

    The sources that the dream reads, from the request that created it.

    - `BetaDreamMemoryStoreInput object`

      The memory store that a dream reads, given as an entry in `inputs`.

      With `output_behavior` set to `update_existing`, the dream writes its result into this memory store. Otherwise the dream doesn't change it.

      - `type: "memory_store"`

      - `memory_store_id: string`

        The ID of the memory store for the dream to read (`memstore_...`).

        The memory store must be in the same workspace as the dream and must not be archived.

        minLength: 1

    - `BetaDreamSessionsInput object`

      The sessions that a dream reads, given as an entry in `inputs`.

      - `type: "sessions"`

      - `session_ids: array of string`

        The IDs of the sessions whose transcripts the dream reads (`sesn_...`).

        Give 1 to 100 IDs, with no duplicates. Each session must be in the same workspace as the dream. Responses list the IDs in sorted order.

  - `instructions: string or null`

    The guidance given when the dream was created, or `null` if none was given.

  - `model: BetaDreamModelConfig`

    The model that runs the dream, from the request that created it.

    The dream uses this model for all of its work. The response always gives the model as an object, even if the request gave only a model ID.

    - `id: string`

      The ID of the model that runs the dream, as given in the request that created it.

      minLength: 1, maxLength: 256

    - `speed: optional "standard" or "fast"`

      How fast the model generates output for the dream. The value is always `standard`, even though the type also lists `fast`.

      - `"standard"`

      - `"fast"`

  - `output_behavior: BetaOutputBehavior`

    Where the dream writes its result, as set in the request that created the dream. If that request left out `output_behavior`, the dream used the `create_new` behavior.

    - `BetaOutputBehaviorCreateNew object`

      Write the result to a new memory store that starts as a copy of the input memory store. This is the default.

      The new memory store is in the same workspace as the dream. The dream doesn't change the input memory store.

      - `type: "create_new"`

    - `BetaOutputBehaviorUpdateExisting object`

      Write the result into the input memory store instead of a new memory store.

      The credential must be allowed to write memory stores, or the request that creates the dream returns a 403 error. If another `update_existing` dream on the same memory store hasn't fully stopped, that request returns a 409 error.

      - `type: "update_existing"`

      - `memory_store_id: string`

        The ID of the memory store for the dream to write its result to (`memstore_...`). It must be the memory store in the `memory_store` entry of `inputs`.

        minLength: 1

  - `outputs: array of BetaDreamOutput`

    A one-item array with the memory store that holds the dream's result, or an empty array until the dream records that memory store.

    The array is empty while the dream is `pending` and for a short time after it starts `running`. It can stay empty if the dream fails or is canceled before then. The memory store holds the complete result only once `status` is `completed`.

    See the [Dreams guide](https://platform.claude.com/docs/en/managed-agents/dreams?sdk=http#use-the-output) for how to review and use the result.

    - `type: "memory_store"`

    - `memory_store_id: string`

      The ID of the memory store that the dream writes its result to (`memstore_...`).

      With `output_behavior` set to `create_new`, this is a new memory store. With `update_existing`, it is the input memory store.

  - `session_id: string or null`

    The ID of the session that runs the dream (`sesn_...`), or `null` if that session hasn't started.

    Stream that session's events to follow what the dream reads and writes.

    See the [Dreams guide](https://platform.claude.com/docs/en/managed-agents/dreams?sdk=http#watch-the-pipeline-run) for how to watch a running dream.

  - `status: BetaDreamStatus`

    Where the dream is in its lifecycle.

    `completed`, `failed`, and `canceled` are final: once a dream has one of these statuses, its status doesn't change again.

    See the [Dreams guide](https://platform.claude.com/docs/en/managed-agents/dreams?sdk=http#lifecycle) for what each status means.

    - `"pending"`

      The dream is waiting to start and hasn't read its inputs yet.

      `outputs` is empty and every `usage` count is zero.

    - `"running"`

      The dream is reading its inputs and writing its result.

      `usage` updates while the dream has this status.

    - `"completed"`

      The dream finished and its output memory store holds the complete result.

    - `"failed"`

      The dream stopped with an error, which `error` describes.

      If `outputs` references a memory store, that memory store keeps what the dream wrote before it stopped.

    - `"canceled"`

      A cancel request stopped the dream before it reached `completed` or `failed`.

      If `outputs` references a memory store, that memory store keeps what the dream wrote. `usage` can keep changing after the cancel.

  - `usage: BetaDreamUsage`

    The dream's token counts, which stop changing once its `status` is `completed` or `failed`. After a cancel, they can keep changing.

    - `cache_creation_input_tokens: number`

      The dream's input tokens that were written to the prompt cache, for both the 5-minute and 1-hour cache durations.

      format: int32

    - `cache_read_input_tokens: number`

      The dream's input tokens that were read from the prompt cache.

      format: int32

    - `input_tokens: number`

      The dream's input tokens that weren't read from or written to the prompt cache.

      format: int32

    - `output_tokens: number`

      The tokens that the model generated for the dream.

      format: int32
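
The `status`, `outputs`, and `usage` descriptions above can be combined to tell whether the output is usable and how many input tokens the dream used. A minimal sketch; both helper names and the printed words are hypothetical, and summing the three input counts assumes they don't overlap, as their descriptions suggest.

```bash
# result_state is a hypothetical helper, not part of the API.
# Usage: result_state STATUS OUTPUTS_LENGTH
result_state() {
  # An empty outputs array means no memory store has been recorded.
  if [ "$2" -eq 0 ]; then
    echo none
    return 0
  fi
  case $1 in
    # Only a completed dream's memory store holds the complete result.
    completed) echo complete ;;
    # The store keeps whatever the dream wrote before it stopped.
    failed|canceled) echo partial ;;
    # Otherwise the dream may still be writing.
    *) echo in-progress ;;
  esac
}

# total_input_tokens is a hypothetical helper, not part of the API.
# Assumption: uncached, cache-write, and cache-read counts don't overlap.
# Usage: total_input_tokens INPUT CACHE_CREATION CACHE_READ
total_input_tokens() {
  echo $(( $1 + $2 + $3 ))
}
```

A total computed for a `canceled` dream may not be final, because `usage` can keep changing after a cancel.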

## Example

```bash
# Set DREAM_ID and ANTHROPIC_API_KEY first. The request has no body.
curl "https://api.anthropic.com/v1/dreams/$DREAM_ID/archive" \
    -X POST \
    -H 'Content-Length: 0' \
    -H 'anthropic-version: 2026-10-21' \
    -H 'anthropic-beta: dreaming-2026-04-21' \
    -H "Authorization: Bearer $ANTHROPIC_API_KEY"
```
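
By default curl exits successfully even when the server returns an HTTP error, so a script has to check the status code itself. A minimal sketch that wraps the same request; `try_archive` is a hypothetical name, and treating a 400 as a `pending` or `running` dream is an assumption, since a 400 may have other causes.

```bash
# try_archive is a hypothetical helper, not part of the API.
# Usage: try_archive DREAM_ID RESPONSE_FILE
try_archive() {
  # -o saves the response body to a file; -w prints only the status code.
  http_code=$(curl -sS -o "$2" -w '%{http_code}' \
    -X POST \
    -H 'Content-Length: 0' \
    -H 'anthropic-version: 2026-10-21' \
    -H 'anthropic-beta: dreaming-2026-04-21' \
    -H "Authorization: Bearer $ANTHROPIC_API_KEY" \
    "https://api.anthropic.com/v1/dreams/$1/archive") || return 1

  case $http_code in
    # Also returned when the dream was already archived.
    200) echo archived ;;
    # Assumption: the likely cause is a pending or running dream.
    400) echo "rejected: the dream may need to be canceled first (see $2)" >&2; return 1 ;;
    *) echo "unexpected HTTP status $http_code (see $2)" >&2; return 1 ;;
  esac
}
```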

### Response (200)

```json
{
  "id": "id",
  "archived_at": "2019-12-27T18:11:19.117Z",
  "created_at": "2019-12-27T18:11:19.117Z",
  "ended_at": "2019-12-27T18:11:19.117Z",
  "error": {
    "message": "message",
    "type": "type"
  },
  "inputs": [
    {
      "memory_store_id": "x",
      "type": "memory_store"
    }
  ],
  "instructions": "instructions",
  "model": {
    "id": "x",
    "speed": "standard"
  },
  "output_behavior": {
    "type": "create_new"
  },
  "outputs": [
    {
      "memory_store_id": "memory_store_id",
      "type": "memory_store"
    }
  ],
  "session_id": "session_id",
  "status": "pending",
  "type": "dream",
  "usage": {
    "cache_creation_input_tokens": 0,
    "cache_read_input_tokens": 0,
    "input_tokens": 0,
    "output_tokens": 0
  }
}
```
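
To confirm that the dream was archived, read `archived_at` from the response, allowing for a `null` `error` and an empty `outputs` array. A minimal sketch, assuming `jq` is installed; `summarize_dream` and its output format are hypothetical.

```bash
# summarize_dream is a hypothetical helper, not part of the API.
# Assumption: jq is installed.
# Reads a dream object on standard input and prints four summary lines.
# The // operator substitutes "none" when error is null or outputs is empty.
summarize_dream() {
  jq -r '
    (if .archived_at == null then "not archived" else "archived at \(.archived_at)" end),
    "status: \(.status)",
    "error: \(.error.type // "none")",
    "output store: \(.outputs[0].memory_store_id // "none")"
  '
}
```

Pipe the curl output into it, or run `summarize_dream < dream.json` on a saved response (`dream.json` is a placeholder file name).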

## Example (Claude Platform on AWS)

```bash
# curl signs the request with AWS Signature Version 4 using the --user credentials.
curl "https://aws-external-anthropic.$AWS_REGION.api.aws/v1/dreams/$DREAM_ID/archive" \
    -X POST \
    -H 'anthropic-version: 2026-10-21' \
    -H 'anthropic-beta: dreaming-2026-04-21' \
    --aws-sigv4 "aws:amz:$AWS_REGION:aws-external-anthropic" \
    --user "$AWS_ACCESS_KEY_ID:$AWS_SECRET_ACCESS_KEY" \
    -H "x-amz-security-token: $AWS_SESSION_TOKEN" \
    -H "anthropic-workspace-id: $ANTHROPIC_AWS_WORKSPACE_ID"
```
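
AWS issues a session token only with temporary credentials, so a script that may run with either kind can send `x-amz-security-token` conditionally. A minimal sketch, assuming curl 7.75.0 or later (for `--aws-sigv4`) and assuming the endpoint accepts long-term credentials; `archive_dream_aws` is a hypothetical name.

```bash
# archive_dream_aws is a hypothetical helper, not part of the API.
# Usage: archive_dream_aws DREAM_ID
archive_dream_aws() {
  dream_id=$1

  # Headers and signing options that are always sent.
  set -- -X POST \
    -H 'anthropic-version: 2026-10-21' \
    -H 'anthropic-beta: dreaming-2026-04-21' \
    --aws-sigv4 "aws:amz:$AWS_REGION:aws-external-anthropic" \
    --user "$AWS_ACCESS_KEY_ID:$AWS_SECRET_ACCESS_KEY" \
    -H "anthropic-workspace-id: $ANTHROPIC_AWS_WORKSPACE_ID"

  # Add the session token only when temporary credentials provide one.
  # Assumption: the endpoint also accepts long-term credentials without it.
  if [ -n "${AWS_SESSION_TOKEN:-}" ]; then
    set -- "$@" -H "x-amz-security-token: $AWS_SESSION_TOKEN"
  fi

  curl -sS "$@" "https://aws-external-anthropic.$AWS_REGION.api.aws/v1/dreams/$dream_id/archive"
}
```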

## Example (Google Cloud, Anthropic managed)

```bash
# gcloud prints an access token for the Application Default Credentials.
curl "https://claude.googleapis.com/v1/projects/$ANTHROPIC_GOOGLE_CLOUD_PROJECT/locations/global/workspaces/$ANTHROPIC_GOOGLE_CLOUD_WORKSPACE_ID/invoke/v1/dreams/$DREAM_ID/archive" \
    -X POST \
    -H 'Content-Length: 0' \
    -H 'anthropic-version: 2026-10-21' \
    -H 'anthropic-beta: dreaming-2026-04-21' \
    -H "Authorization: Bearer $(gcloud auth application-default print-access-token)"
```