---
title: Archive a Memory Store (Amazon Bedrock)
url: https://platform.claude.com/docs/en/api/beta/bedrock/memory_stores/archive
---

# Archive a Memory Store (Amazon Bedrock)

**POST** `/anthropic/v1/memory_stores/{memory_store_id}/archive`

Archives a memory store and returns the store object.

## Path parameters

- `memory_store_id: string`

  The ID of the memory store to archive (`memstore_...`). Archiving can't be undone. Archiving a store that is already archived returns it unchanged.
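
Because archiving can't be undone, it can be worth rejecting a malformed ID before sending anything. A minimal sketch, assuming the path parameter follows the same pattern documented for the returned `id` field. The helper name `archive_path` is hypothetical.

```bash
# Hypothetical helper: print the archive path for a store ID,
# or return 1 if the ID does not look like a memory store ID.
archive_path() {
  local id="$1"
  # Assumption: the path parameter uses the pattern of the returned `id` field.
  local pattern='^memstore_(local_)?[0-9A-Za-z]{24}$'

  if [[ ! "$id" =~ $pattern ]]; then
    echo "invalid memory store ID: $id" >&2
    return 1
  fi
  printf '/anthropic/v1/memory_stores/%s/archive\n' "$id"
}

archive_path memstore_01Wf3kQ8tZxB2mVr7HcJ4aNd
# /anthropic/v1/memory_stores/memstore_01Wf3kQ8tZxB2mVr7HcJ4aNd/archive
```

This check only catches malformed IDs. It can't tell whether a well-formed ID names the store you meant to archive.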

## Headers

- `"anthropic-version": optional string`

  The version of the Claude API you want to use.

  Read more about [versioning and our version history](https://platform.claude.com/docs/en/api/versioning?sdk=http).

- `"anthropic-beta": optional array of AnthropicBeta`

  This endpoint is in beta: although the header is typed as optional, requests must include `managed-agents-2026-04-01` in it.

  - `string`

  - `"computer-use-2024-10-22"`

  - `"computer-use-2025-01-24"`

  - `"output-128k-2025-02-19"`

  - `"mcp-client-2025-04-04"`

  - `"mcp-client-2025-11-20"`

  - `"dev-full-thinking-2025-05-14"`

  - `"interleaved-thinking-2025-05-14"`

  - `"code-execution-2025-05-22"`

  - `"context-1m-2025-08-07"`

  - `"context-management-2025-06-27"`

  - `"model-context-window-exceeded-2025-08-26"`

  - `"fast-mode-2026-02-01"`

  - `"output-300k-2026-03-24"`

  - `"user-profiles-2026-03-24"`

  - `"user-profiles-2026-08-18"`

  - `"user-profiles-2026-09-04"`

  - `"advisor-tool-2026-03-01"`

  - `"managed-agents-2026-04-01"`

  - `"dreaming-2026-04-21"`

  - `"thinking-token-count-2026-05-13"`

  - `"server-side-fallback-2026-06-01"`

  - `"server-side-fallback-2026-07-01"`

  - `"fallback-credit-2026-06-01"`

  - `"fallback-credit-2026-07-01"`

  - `"agent-memory-2026-07-22"`

  - `"mid-conversation-tool-changes-2026-07-01"`

  - `"compact-2026-01-12"`

  - `"computer-use-2025-11-24"`

  - `"mcp-tunnels-2026-06-22"`

  - `"structured-outputs-2025-11-13"`

  - `"task-budgets-2026-03-13"`

  - `"thinking-display-updates-2026-08-18"`

  - `"mid-conversation-output-config-2026-07-01"`

  - `"thinking-binding-controls-2026-08-01"`

  - `"mid-conversation-system-clear-at-2026-08-21"`

  - `"compact-2026-09-04"`

  - `"inline-tools-2026-09-15"`

  - `"mcp-client-2026-09-15"`

  - `"ce-plugins-2026-09-01"`

  - `"spend-limit-reads-2026-09-26"`

  - `"telemetry-destinations-2026-08-11"`

  - `"webhooks-2026-10-07"`

  - `"admin-user-sign-out-2026-10-08"`

  - `"message-threads-2026-08-12"`

  - `"analytics-usage-cost-2026-08-24"`

  - `"experimental-claude-tag-2026-10-21"`

  - `"admin-ip-allowlist-2026-10-22"`

  - `"ce-claude-code-managed-settings-2026-10-06"`

  - `"ce-connectors-2026-09-16"`

  - `"ce-project-tags-2026-10-09"`

  - `"efs-2026-10-01"`

  - `"google-managed-data-controls-2026-09-01"`

  - `"mcp-client-2026-11-21"`

  - `"platform-efs-attestation-2026-11-05"`

  - `"resumption-2026-10-08"`

  - `"thinking-display-titles-2026-12-01"`

  - `"user-profiles-billing-2026-10-01"`
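
The header takes an array of betas, and `managed-agents-2026-04-01` must always be one of them. A minimal sketch of building the header line, where several values are sent as one comma-separated list. The helper name `beta_header` is hypothetical.

```bash
# Hypothetical helper: print an anthropic-beta header line that always
# starts with the required beta and appends each extra beta once.
beta_header() {
  local value='managed-agents-2026-04-01'
  local beta

  for beta in "$@"; do
    case ",$value," in
      *",$beta,"*) ;;               # already in the list, skip it
      *) value="$value,$beta" ;;    # values are comma-separated
    esac
  done
  printf 'anthropic-beta: %s\n' "$value"
}

beta_header
# anthropic-beta: managed-agents-2026-04-01
beta_header feature1
# anthropic-beta: managed-agents-2026-04-01,feature1
```

The output can be passed to curl as `-H "$(beta_header)"`. The second call only illustrates the joining; this endpoint requires just the first value.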

## Returns

- `BetaManagedAgentsBedrockMemoryStore object`

  A `memory_store` on Amazon Bedrock: a named container for agent memories. Attach a store to a session via `resources[]`.

  - `type: "memory_store"`

  - `id: string`

    The unique ID of the memory store (`memstore_...`). Use it to attach the store to a session.

    pattern: `^memstore_(local_)?[0-9A-Za-z]{24}$`

  - `archived_at: string or null`

    When the memory store was archived. Null if it hasn't been archived.

    format: date-time

  - `backend: BetaManagedAgentsMemoryStoreBackend`

    Where the store's memories are kept. This value never changes.

    - `BetaManagedAgentsManagedMemoryStoreBackend object`

      The service manages the memories. You supply no S3 bucket, and nothing is mounted in the sandbox.

      - `type: "managed"`

  - `created_at: string`

    When the memory store was created.

    format: date-time

  - `created_by: BetaManagedAgentsCallerIdentity or null`

    The caller that created the memory store. Null when no creator was recorded.

    - `BetaManagedAgentsPersonActor object`

      A person who signed in through an identity provider.

      - `type: "person_actor"`

      - `issuer: string`

        The person's identity provider.

        maxLength: 512

      - `subject: string`

        The person's subject identifier at that identity provider.

        maxLength: 1024

    - `BetaManagedAgentsRoleActor object`

      An IAM role.

      - `type: "role_actor"`

      - `arn: string`

        The IAM role's ARN.

        maxLength: 768

      - `role_id: string`

        The IAM role's unique ID.

        maxLength: 128

    - `BetaManagedAgentsIAMUserActor object`

      An IAM user.

      - `type: "iam_user_actor"`

      - `arn: string`

        The IAM user's ARN at the time of the request. Renaming the user changes its ARN but not its ID.

        maxLength: 768

      - `iam_user_id: string`

        The IAM user's unique ID.

        maxLength: 128

    - `BetaManagedAgentsRootUserActor object`

      The root user of an AWS account.

      - `type: "root_user_actor"`

      - `arn: string`

        The root user's ARN.

        maxLength: 768

  - `description: string`

    Free-text description of what the store contains. Empty string when unset.

  - `metadata: map[string]`

    Key-value pairs for your own use.

  - `name: string`

    Human-readable name for the store.

  - `resource_arn: string or null`

    The ARN of the memory store itself, not of an IAM role. This value never changes. Null for a store that was created without one.

    maxLength: 512

  - `updated_at: string`

    When the memory store was last changed. Archiving also sets it, but only the first time; archiving an already archived store leaves it unchanged.

    format: date-time
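
`created_by` is a union keyed on `type`, and each variant identifies the caller with different fields. A minimal sketch of choosing which fields to key on, assuming you prefer unique IDs over ARNs where a variant has both (an IAM user's ARN changes on rename). The helper name `identity_fields` and this mapping are illustrative, not part of the API.

```bash
# Hypothetical helper: given created_by.type, print the field names
# (one per line) to use as a key for that caller.
identity_fields() {
  case "$1" in
    person_actor)    printf '%s\n' issuer subject ;;  # assumption: a subject is unique only per issuer
    role_actor)      printf '%s\n' role_id ;;         # assumption: prefer the unique ID to the ARN
    iam_user_actor)  printf '%s\n' iam_user_id ;;     # survives a rename, unlike the ARN
    root_user_actor) printf '%s\n' arn ;;             # the only identifying field
    *)
      echo "unknown created_by type: $1" >&2
      return 1
      ;;
  esac
}

identity_fields iam_user_actor
# iam_user_id
```

`created_by` can also be null, so check for that before reading `type`.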

## Example

```bash
curl "https://bedrock.$AWS_REGION.amazonaws.com/anthropic/v1/memory_stores/$MEMORY_STORE_ID/archive" \
    -X POST \
    -H 'anthropic-version: 2026-10-21' \
    -H 'anthropic-beta: managed-agents-2026-04-01' \
    --aws-sigv4 "aws:amz:$AWS_REGION:bedrock" \
    --user "$AWS_ACCESS_KEY_ID:$AWS_SECRET_ACCESS_KEY" \
    -H "x-amz-security-token: $AWS_SESSION_TOKEN"
```
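
In a script, the same request can be wrapped in a function. A minimal sketch, assuming a curl version with `--aws-sigv4` (7.75.0 or later) and that the session token header is needed only with temporary credentials. The function name `archive_memory_store` and the retry count are hypothetical.

```bash
# Hypothetical wrapper around the archive request.
archive_memory_store() {
  local id="${1:?usage: archive_memory_store MEMORY_STORE_ID}"
  local region="${AWS_REGION:?AWS_REGION is not set}"
  local args=(
    --silent --show-error
    --fail       # exit non-zero on HTTP status 400 or above
    --retry 3    # assumption: three retries on transient errors
    -X POST
    -H 'anthropic-version: 2026-10-21'
    -H 'anthropic-beta: managed-agents-2026-04-01'
    --aws-sigv4 "aws:amz:$region:bedrock"
    --user "${AWS_ACCESS_KEY_ID:?}:${AWS_SECRET_ACCESS_KEY:?}"
  )

  # Assumption: only temporary credentials come with a session token.
  if [[ -n "${AWS_SESSION_TOKEN:-}" ]]; then
    args+=(-H "x-amz-security-token: $AWS_SESSION_TOKEN")
  fi

  curl "${args[@]}" \
    "https://bedrock.$region.amazonaws.com/anthropic/v1/memory_stores/$id/archive"
}
```

Call it as `archive_memory_store "$MEMORY_STORE_ID"`. Retrying this POST should be safe because archiving an already archived store returns it unchanged.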

### Response (200)

```json
{
  "id": "memstore_01Wf3kQ8tZxB2mVr7HcJ4aNd",
  "archived_at": null,
  "backend": {
    "type": "managed"
  },
  "created_at": "2026-03-15T10:00:00Z",
  "created_by": {
    "arn": "arn:aws:iam::111122223333:role/ExampleRole",
    "role_id": "AROAEXAMPLEID",
    "type": "role_actor"
  },
  "description": "Per-user preferences and project context.",
  "metadata": {},
  "name": "User Preferences",
  "resource_arn": null,
  "type": "memory_store",
  "updated_at": "2026-03-15T10:00:00Z"
}
```
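
To confirm the result, check that `archived_at` is not null. A minimal sketch, assuming `jq` is installed. The helper name `is_archived` and the trimmed sample body are hypothetical.

```bash
# Hypothetical helper: read a response body on stdin and succeed only if
# it is a memory store whose top-level archived_at is set.
# With -e, jq exits non-zero when the result is false or null.
is_archived() {
  jq -e '.type == "memory_store" and .archived_at != null' > /dev/null
}

# Hypothetical, trimmed response body used only for illustration.
response='{"type": "memory_store", "archived_at": "2026-03-15T10:00:00Z"}'

if printf '%s' "$response" | is_archived; then
  echo "archived"
else
  echo "not archived"
fi
# archived
```

Parsing the JSON, rather than searching the text, avoids matching a `metadata` key that happens to be named `archived_at`.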