---
title: Archive a Memory Store
url: https://platform.claude.com/docs/en/api/beta/memory_stores/archive
---

# Archive a Memory Store

See the [Amazon Bedrock version](/docs/en/api/http/beta/bedrock/memory_stores/archive.md) of this page.

**POST** `/v1/memory_stores/{memory_store_id}/archive`

Archives a memory store and returns the store object.

## Path parameters

- `memory_store_id: string`

  The ID of the memory store to archive (`memstore_...`).

  Archiving can't be undone. Archiving a store that is already archived returns it unchanged.
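
Because archiving is permanent, it can help to check the ID before building the request path. This is a minimal sketch: the `archive_path` helper and the ID `memstore_example` are hypothetical, and it assumes a prefix check is enough to catch an obviously wrong value.

```bash
# Hypothetical helper: print the archive path for a memory store ID.
archive_path() {
  case "$1" in
    # Assumption: "memstore_" plus at least one character counts as plausible.
    memstore_?*) printf '/v1/memory_stores/%s/archive\n' "$1" ;;
    *) echo "not a memory store ID: $1" >&2; return 1 ;;
  esac
}

# Hypothetical ID; prints /v1/memory_stores/memstore_example/archive
archive_path memstore_example
```

Since a repeated call returns the store unchanged, resending the request after a timeout should be safe.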

## Headers

- `"anthropic-version": optional string`

  The version of the Claude API you want to use.

  Read more about [versioning and our version history](https://platform.claude.com/docs/en/api/versioning?sdk=http).

- `"anthropic-beta": optional array of AnthropicBeta`

  This endpoint is in beta: although the header is typed as optional, requests must send `agent-memory-2026-07-22` or `managed-agents-2026-04-01` in it.

  - `string`

  - `"computer-use-2024-10-22"`

  - `"computer-use-2025-01-24"`

  - `"output-128k-2025-02-19"`

  - `"mcp-client-2025-04-04"`

  - `"mcp-client-2025-11-20"`

  - `"dev-full-thinking-2025-05-14"`

  - `"interleaved-thinking-2025-05-14"`

  - `"code-execution-2025-05-22"`

  - `"context-1m-2025-08-07"`

  - `"context-management-2025-06-27"`

  - `"model-context-window-exceeded-2025-08-26"`

  - `"fast-mode-2026-02-01"`

  - `"output-300k-2026-03-24"`

  - `"user-profiles-2026-03-24"`

  - `"user-profiles-2026-08-18"`

  - `"user-profiles-2026-09-04"`

  - `"advisor-tool-2026-03-01"`

  - `"managed-agents-2026-04-01"`

  - `"dreaming-2026-04-21"`

  - `"thinking-token-count-2026-05-13"`

  - `"server-side-fallback-2026-06-01"`

  - `"server-side-fallback-2026-07-01"`

  - `"fallback-credit-2026-06-01"`

  - `"fallback-credit-2026-07-01"`

  - `"agent-memory-2026-07-22"`

  - `"mid-conversation-tool-changes-2026-07-01"`

  - `"compact-2026-01-12"`

  - `"computer-use-2025-11-24"`

  - `"mcp-tunnels-2026-06-22"`

  - `"structured-outputs-2025-11-13"`

  - `"task-budgets-2026-03-13"`

  - `"thinking-display-updates-2026-08-18"`

  - `"mid-conversation-output-config-2026-07-01"`

  - `"thinking-binding-controls-2026-08-01"`

  - `"mid-conversation-system-clear-at-2026-08-21"`

  - `"compact-2026-09-04"`

  - `"inline-tools-2026-09-15"`

  - `"mcp-client-2026-09-15"`

  - `"ce-plugins-2026-09-01"`

  - `"spend-limit-reads-2026-09-26"`

  - `"telemetry-destinations-2026-08-11"`

  - `"webhooks-2026-10-07"`

  - `"admin-user-sign-out-2026-10-08"`

  - `"message-threads-2026-08-12"`

  - `"analytics-usage-cost-2026-08-24"`

  - `"experimental-claude-tag-2026-10-21"`

  - `"admin-ip-allowlist-2026-10-22"`

  - `"ce-claude-code-managed-settings-2026-10-06"`

  - `"ce-connectors-2026-09-16"`

  - `"ce-project-tags-2026-10-09"`

  - `"efs-2026-10-01"`

  - `"google-managed-data-controls-2026-09-01"`

  - `"mcp-client-2026-11-21"`

  - `"platform-efs-attestation-2026-11-05"`

  - `"resumption-2026-10-08"`

  - `"thinking-display-titles-2026-12-01"`

  - `"user-profiles-billing-2026-10-01"`

- `"anthropic-workspace-id": optional string`

  Selects the Workspace for this request. The value is a Workspace ID (for example, `wrkspc_011CZkZaBF1tNoB5wlCeusgy`).

  Only needed for credentials that can act on more than one Workspace. A credential that belongs to a specific Workspace may omit it; if sent, it must match that Workspace.
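
The header rules above can be sketched as a small helper that always sends the version and beta headers and adds the Workspace header only when an ID is given. The `archive_headers` name is hypothetical, and the sketch assumes the version and beta values used in this page's examples.

```bash
# Hypothetical helper: print one request header per line.
archive_headers() {
  # Assumption: the version and beta values from this page's examples.
  echo 'anthropic-version: 2026-10-21'
  echo 'anthropic-beta: agent-memory-2026-07-22'
  # Add the Workspace header only when an ID is passed as the first argument.
  if [ -n "${1:-}" ]; then
    echo "anthropic-workspace-id: $1"
  fi
}

archive_headers wrkspc_011CZkZaBF1tNoB5wlCeusgy
```

With curl 7.55.0 or later, you can pipe this output into `curl -H @-`, which reads headers from standard input. Authentication headers still need to be added separately.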

## Returns

- `BetaManagedAgentsMemoryStore object`

  A `memory_store`: a named container for agent memories, scoped to a Workspace. Attach a store to a session via `resources[]` to mount it as a directory the agent can read and write.

  - `type: "memory_store"`

  - `id: string`

    The unique ID of the memory store (`memstore_...`). Use it to attach the store to a session.

  - `archived_at: string or null`

    When the memory store was archived, in RFC 3339 format, or `null` if it hasn't been archived.

    Archiving can't be undone. You can't attach an archived store to new sessions, create or update its memories, or update the store itself. You can still read and delete its memories, redact their versions, and delete the store.

    See the [memory guide](https://platform.claude.com/docs/en/managed-agents/memory?sdk=http#archive-a-store) to learn more about archiving.

    format: date-time

  - `created_at: string`

    When the memory store was created, in RFC 3339 format.

    format: date-time

  - `description: string`

    Free-text description of what the store contains, up to 1,024 characters. It is included in the agent's system prompt when the store is attached, so write it for the agent. Empty string when unset.

  - `metadata: map[string]`

    Key-value pairs for your own use, such as the end user that the store belongs to.

    A store has at most 16 pairs. Keys are 1 to 64 characters long, and values are at most 512 characters long. You can't filter lists by metadata.

  - `name: string`

    Human-readable name for the store, 1 to 255 characters long. The store's mount-path slug under `/mnt/memory/` is derived from this name.

  - `updated_at: string`

    When the memory store was last changed, in RFC 3339 format.

    This timestamp updates when you change the store's `name`, `description`, or `metadata`, or archive the store. Changes to the store's memories don't update it.

    format: date-time
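
The restrictions listed under `archived_at` can be sketched as a lookup that a script might consult before acting on an archived store. The `allowed_when_archived` helper and the operation labels are hypothetical names for illustration, not API identifiers.

```bash
# Hypothetical helper: report whether an operation works on an archived store.
# The operation labels are illustrative, not API identifiers.
allowed_when_archived() {
  case "$1" in
    read_memory|delete_memory|redact_version|delete_store) echo yes ;;
    attach_to_new_session|create_memory|update_memory|update_store) echo no ;;
    # Anything this page doesn't describe is reported as unknown.
    *) echo unknown ;;
  esac
}

allowed_when_archived read_memory    # prints yes
allowed_when_archived update_store   # prints no
```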

## Example

```bash
# The request has no body, so Content-Length is 0.
curl "https://api.anthropic.com/v1/memory_stores/$MEMORY_STORE_ID/archive" \
    -X POST \
    -H 'Content-Length: 0' \
    -H 'anthropic-version: 2026-10-21' \
    -H 'anthropic-beta: agent-memory-2026-07-22' \
    -H "Authorization: Bearer $ANTHROPIC_API_KEY"
```

### Response (200)

```json
{
  "id": "id",
  "archived_at": "2019-12-27T18:11:19.117Z",
  "created_at": "2019-12-27T18:11:19.117Z",
  "description": "description",
  "metadata": {
    "foo": "string"
  },
  "name": "name",
  "type": "memory_store",
  "updated_at": "2019-12-27T18:11:19.117Z"
}
```
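
To confirm the result, check that `archived_at` holds a timestamp rather than `null`. This is a minimal sketch: the `is_archived` helper is hypothetical, and it assumes no `metadata` key is also named `archived_at`, since it matches text instead of parsing JSON.

```bash
# Hypothetical helper: succeed when the JSON on stdin has a string archived_at.
# Assumption: no metadata key is also named "archived_at".
is_archived() {
  grep -Eq '"archived_at"[[:space:]]*:[[:space:]]*"'
}

# Trimmed copy of the sample response; prints archived
if echo '{"archived_at": "2019-12-27T18:11:19.117Z"}' | is_archived; then
  echo archived
else
  echo active
fi
```

A JSON parser such as `jq` is the more robust choice when metadata keys aren't under your control.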

## Example (Claude Platform on AWS)

```bash
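# --aws-sigv4 requires curl 7.75.0 or later.
# x-amz-security-token is needed only with temporary AWS credentials.
curl "https://aws-external-anthropic.$AWS_REGION.api.aws/v1/memory_stores/$MEMORY_STORE_ID/archive" \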
    -X POST \
    -H 'anthropic-version: 2026-10-21' \
    -H 'anthropic-beta: agent-memory-2026-07-22' \
    --aws-sigv4 "aws:amz:$AWS_REGION:aws-external-anthropic" \
    --user "$AWS_ACCESS_KEY_ID:$AWS_SECRET_ACCESS_KEY" \
    -H "x-amz-security-token: $AWS_SESSION_TOKEN" \
    -H "anthropic-workspace-id: $ANTHROPIC_AWS_WORKSPACE_ID"
```

## Example (Google Cloud, Anthropic managed)

```bash
# The access token comes from gcloud Application Default Credentials.
curl "https://claude.googleapis.com/v1/projects/$ANTHROPIC_GOOGLE_CLOUD_PROJECT/locations/global/workspaces/$ANTHROPIC_GOOGLE_CLOUD_WORKSPACE_ID/invoke/v1/memory_stores/$MEMORY_STORE_ID/archive" \
    -X POST \
    -H 'Content-Length: 0' \
    -H 'anthropic-version: 2026-10-21' \
    -H 'anthropic-beta: agent-memory-2026-07-22' \
    -H "Authorization: Bearer $(gcloud auth application-default print-access-token)"
```
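
The three examples share the same route and differ in its prefix. A minimal sketch that picks the URL per platform follows; the `archive_url` helper, the platform labels, and the ID `memstore_example` are hypothetical, and it assumes the environment variables from the examples are set.

```bash
# Hypothetical helper: print the archive URL. Usage: archive_url PLATFORM STORE_ID
# The platform labels (anthropic, aws, gcp) are illustrative.
archive_url() {
  route="/v1/memory_stores/$2/archive"
  case "$1" in
    anthropic) echo "https://api.anthropic.com$route" ;;
    # Assumption: AWS_REGION is set.
    aws) echo "https://aws-external-anthropic.$AWS_REGION.api.aws$route" ;;
    # Assumption: the project and Workspace variables are set.
    gcp) echo "https://claude.googleapis.com/v1/projects/$ANTHROPIC_GOOGLE_CLOUD_PROJECT/locations/global/workspaces/$ANTHROPIC_GOOGLE_CLOUD_WORKSPACE_ID/invoke$route" ;;
    *) echo "unknown platform: $1" >&2; return 1 ;;
  esac
}

# Hypothetical ID; prints https://api.anthropic.com/v1/memory_stores/memstore_example/archive
archive_url anthropic memstore_example
```

The helper covers only the URL; each platform still needs its own authentication options.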