---
title: Archive a Vault
url: https://platform.claude.com/docs/en/api/beta/vaults/archive
---

# Archive a Vault

**POST** `/v1/vaults/{vault_id}/archive`

Archives the vault identified by `vault_id` and returns the vault object.

## Path parameters

- `vault_id: string`

  Unique identifier of the vault to archive.
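
The sketch below shows how `vault_id` slots into the request path. The `archive_path` helper is hypothetical. The prefix check assumes every vault ID starts with `vlt_`, as the `id` field under Returns suggests.

```bash
# Hypothetical helper: print the archive path for a vault ID.
archive_path() {
  case "$1" in
    # Assumption: vault IDs are "vlt_" followed by at least one character.
    vlt_?*) printf '/v1/vaults/%s/archive\n' "$1" ;;
    *) echo "unexpected vault ID: $1" >&2; return 1 ;;
  esac
}

archive_path "vlt_011CZkZDLs7fYzm1hXNPeRjv"
# /v1/vaults/vlt_011CZkZDLs7fYzm1hXNPeRjv/archive
```

The check also rejects an empty `$VAULT_ID`, which would otherwise produce the malformed path `/v1/vaults//archive`.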

## Headers

- `"anthropic-version": optional string`

  The version of the Claude API you want to use.

  See [API versioning and version history](https://platform.claude.com/docs/en/api/versioning?sdk=http) for details.

- `"anthropic-beta": optional array of AnthropicBeta`

  Although the header is typed as optional, this endpoint is in beta, so every request must include `managed-agents-2026-04-01` in this header.

  - `string`

  - `"computer-use-2024-10-22"`

  - `"computer-use-2025-01-24"`

  - `"output-128k-2025-02-19"`

  - `"mcp-client-2025-04-04"`

  - `"mcp-client-2025-11-20"`

  - `"dev-full-thinking-2025-05-14"`

  - `"interleaved-thinking-2025-05-14"`

  - `"code-execution-2025-05-22"`

  - `"context-1m-2025-08-07"`

  - `"context-management-2025-06-27"`

  - `"model-context-window-exceeded-2025-08-26"`

  - `"fast-mode-2026-02-01"`

  - `"output-300k-2026-03-24"`

  - `"user-profiles-2026-03-24"`

  - `"user-profiles-2026-08-18"`

  - `"user-profiles-2026-09-04"`

  - `"advisor-tool-2026-03-01"`

  - `"managed-agents-2026-04-01"`

  - `"dreaming-2026-04-21"`

  - `"thinking-token-count-2026-05-13"`

  - `"server-side-fallback-2026-06-01"`

  - `"server-side-fallback-2026-07-01"`

  - `"fallback-credit-2026-06-01"`

  - `"fallback-credit-2026-07-01"`

  - `"agent-memory-2026-07-22"`

  - `"mid-conversation-tool-changes-2026-07-01"`

  - `"compact-2026-01-12"`

  - `"computer-use-2025-11-24"`

  - `"mcp-tunnels-2026-06-22"`

  - `"structured-outputs-2025-11-13"`

  - `"task-budgets-2026-03-13"`

  - `"thinking-display-updates-2026-08-18"`

  - `"mid-conversation-output-config-2026-07-01"`

  - `"thinking-binding-controls-2026-08-01"`

  - `"mid-conversation-system-clear-at-2026-08-21"`

  - `"compact-2026-09-04"`

  - `"inline-tools-2026-09-15"`

  - `"mcp-client-2026-09-15"`

  - `"ce-plugins-2026-09-01"`

  - `"spend-limit-reads-2026-09-26"`

  - `"telemetry-destinations-2026-08-11"`

  - `"webhooks-2026-10-07"`

  - `"admin-user-sign-out-2026-10-08"`

  - `"message-threads-2026-08-12"`

  - `"analytics-usage-cost-2026-08-24"`

  - `"experimental-claude-tag-2026-10-21"`

  - `"admin-ip-allowlist-2026-10-22"`

  - `"ce-claude-code-managed-settings-2026-10-06"`

  - `"ce-connectors-2026-09-16"`

  - `"ce-project-tags-2026-10-09"`

  - `"efs-2026-10-01"`

  - `"google-managed-data-controls-2026-09-01"`

  - `"mcp-client-2026-11-21"`

  - `"platform-efs-attestation-2026-11-05"`

  - `"resumption-2026-10-08"`

  - `"thinking-display-titles-2026-12-01"`

  - `"user-profiles-billing-2026-10-01"`

- `"anthropic-workspace-id": optional string`

  Selects the Workspace for this request. The value is a Workspace ID (for example, `wrkspc_011CZkZaBF1tNoB5wlCeusgy`).

  Needed only for credentials that can act on more than one Workspace. A credential that belongs to a specific Workspace may omit the header; if the header is sent, its value must match that Workspace.
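
The header rules can be sketched as a small function that always sends the required beta and adds the Workspace header only when an ID is supplied. The `build_headers` helper and its arguments are hypothetical, and the version value is the one used in this page's examples. Joining several betas with commas in a single header is an assumption.

```bash
# Hypothetical helper: print one header per line.
# $1: optional extra betas, $2: optional Workspace ID.
build_headers() {
  local betas="managed-agents-2026-04-01"  # required by this endpoint
  if [ -n "${1:-}" ]; then
    # Assumption: multiple betas are comma-separated in one header.
    betas="$betas,$1"
  fi
  printf 'anthropic-version: %s\n' "2026-10-21"
  printf 'anthropic-beta: %s\n' "$betas"
  # Send the Workspace header only when an ID was given.
  if [ -n "${2:-}" ]; then
    printf 'anthropic-workspace-id: %s\n' "$2"
  fi
}

build_headers "" "wrkspc_011CZkZaBF1tNoB5wlCeusgy"
# anthropic-version: 2026-10-21
# anthropic-beta: managed-agents-2026-04-01
# anthropic-workspace-id: wrkspc_011CZkZaBF1tNoB5wlCeusgy
```

With curl 7.55.0 or later, the output can be saved to a file and passed as `-H @headers.txt` (the file name is hypothetical).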

## Returns

- `BetaManagedAgentsVault object`

  A vault that stores credentials for use by agents during sessions.

  - `type: "vault"`

  - `id: string`

    The unique ID of the vault (`vlt_...`).

  - `archived_at: string or null`

    When the vault was archived, or `null` if it is not archived.

    format: date-time

  - `created_at: string`

    When the vault was created, as a timestamp in RFC 3339 format.

    format: date-time

  - `display_name: string`

    Human-readable name for the vault.

  - `metadata: map[string]`

    Arbitrary key-value metadata attached to the vault.

  - `updated_at: string`

    When the vault was last updated, as a timestamp in RFC 3339 format.

    format: date-time
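
Because `archived_at` is either `null` or a timestamp, it can be used to read a vault's archive state. The sketch below does this with `grep` alone. The `vault_state` helper, its output labels, and the sample bodies (including the timestamp) are hypothetical.

```bash
# Hypothetical helper: classify a vault JSON body passed as $1.
vault_state() {
  local body
  body=$(printf '%s' "$1" | tr -d '\n')  # join lines, since grep matches per line
  # Test for null first: metadata values are strings, so only the
  # top-level field should match this pattern.
  if printf '%s' "$body" | grep -Eq '"archived_at"[[:space:]]*:[[:space:]]*null'; then
    echo "not-archived"
  elif printf '%s' "$body" | grep -Eq '"archived_at"[[:space:]]*:[[:space:]]*"'; then
    echo "archived"
  else
    echo "unknown"  # no archived_at field in the body
  fi
}

# Hypothetical, trimmed sample bodies.
vault_state '{"type": "vault", "archived_at": null}'                    # not-archived
vault_state '{"type": "vault", "archived_at": "2026-03-16T09:00:00Z"}'  # archived
```

Where `jq` is available, a real JSON parse such as `jq -e '.archived_at != null'` is more robust than pattern matching.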

## Example

```bash
# Requires VAULT_ID and ANTHROPIC_API_KEY. The request has no body.
curl "https://api.anthropic.com/v1/vaults/$VAULT_ID/archive" \
    -X POST \
    -H 'Content-Length: 0' \
    -H 'anthropic-version: 2026-10-21' \
    -H 'anthropic-beta: managed-agents-2026-04-01' \
    -H "Authorization: Bearer $ANTHROPIC_API_KEY"
```

### Response (200)

```json
{
  "id": "vlt_011CZkZDLs7fYzm1hXNPeRjv",
  "archived_at": null,
  "created_at": "2026-03-15T10:00:00Z",
  "display_name": "Example vault",
  "metadata": {
    "environment": "production"
  },
  "type": "vault",
  "updated_at": "2026-03-15T10:00:00Z"
}
```
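
In a script, it can help to fail when the call does not return 200. The sketch below wraps the same request and splits the HTTP status from the body. The `archive_vault` helper is hypothetical, and treating every status other than 200 as a failure is an assumption.

```bash
# Hypothetical helper: archive the vault whose ID is $1.
# Requires ANTHROPIC_API_KEY.
archive_vault() {
  local response http_status body
  # -w appends the HTTP status code on its own final line.
  response=$(curl -sS -w '\n%{http_code}' \
      "https://api.anthropic.com/v1/vaults/$1/archive" \
      -X POST \
      -H 'Content-Length: 0' \
      -H 'anthropic-version: 2026-10-21' \
      -H 'anthropic-beta: managed-agents-2026-04-01' \
      -H "Authorization: Bearer $ANTHROPIC_API_KEY") || return 1
  http_status=$(printf '%s\n' "$response" | tail -n 1)  # last line
  body=$(printf '%s\n' "$response" | sed '$d')          # everything before it
  # Assumption: any status other than 200 counts as a failure.
  if [ "$http_status" = "200" ]; then
    printf '%s\n' "$body"
  else
    printf 'HTTP %s: %s\n' "$http_status" "$body" >&2
    return 1
  fi
}
```

Call it as `archive_vault "$VAULT_ID"`. The sketch relies on the status code rather than on `archived_at`, since the sample response shows that field as `null`.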

## Example (Claude Platform on AWS)

```bash
# Signs the request with AWS Signature Version 4 using the AWS_* credentials.
curl "https://aws-external-anthropic.$AWS_REGION.api.aws/v1/vaults/$VAULT_ID/archive" \
    -X POST \
    -H 'anthropic-version: 2026-10-21' \
    -H 'anthropic-beta: managed-agents-2026-04-01' \
    --aws-sigv4 "aws:amz:$AWS_REGION:aws-external-anthropic" \
    --user "$AWS_ACCESS_KEY_ID:$AWS_SECRET_ACCESS_KEY" \
    -H "x-amz-security-token: $AWS_SESSION_TOKEN" \
    -H "anthropic-workspace-id: $ANTHROPIC_AWS_WORKSPACE_ID"
```

## Example (Google Cloud, Anthropic managed)

```bash
# Authenticates with an access token from Application Default Credentials.
curl "https://claude.googleapis.com/v1/projects/$ANTHROPIC_GOOGLE_CLOUD_PROJECT/locations/global/workspaces/$ANTHROPIC_GOOGLE_CLOUD_WORKSPACE_ID/invoke/v1/vaults/$VAULT_ID/archive" \
    -X POST \
    -H 'Content-Length: 0' \
    -H 'anthropic-version: 2026-10-21' \
    -H 'anthropic-beta: managed-agents-2026-04-01' \
    -H "Authorization: Bearer $(gcloud auth application-default print-access-token)"
```
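
All three examples end in the same `/v1/vaults/{vault_id}/archive` path and differ in base URL and authentication. The sketch below factors out only the URL. The `archive_url` helper and the platform labels `anthropic`, `aws`, and `gcp` are hypothetical; the URLs and environment variables come from the examples on this page.

```bash
# Hypothetical helper: print the archive URL.
# $1: platform label (hypothetical), $2: vault ID.
archive_url() {
  local base
  case "$1" in
    anthropic) base="https://api.anthropic.com" ;;
    aws) base="https://aws-external-anthropic.$AWS_REGION.api.aws" ;;
    gcp) base="https://claude.googleapis.com/v1/projects/$ANTHROPIC_GOOGLE_CLOUD_PROJECT/locations/global/workspaces/$ANTHROPIC_GOOGLE_CLOUD_WORKSPACE_ID/invoke" ;;
    *) echo "unknown platform: $1" >&2; return 1 ;;
  esac
  # The path suffix is shared by every platform.
  printf '%s/v1/vaults/%s/archive\n' "$base" "$2"
}

archive_url anthropic "vlt_011CZkZDLs7fYzm1hXNPeRjv"
# https://api.anthropic.com/v1/vaults/vlt_011CZkZDLs7fYzm1hXNPeRjv/archive
```

Each platform still needs its own authentication options, which this helper does not cover.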