---
title: Archive Agent (Amazon Bedrock)
url: https://platform.claude.com/docs/en/api/beta/bedrock/agents/archive
---

# Archive Agent (Amazon Bedrock)

**POST** `/anthropic/v1/agents/{agent_id}/archive`

Archives an agent and returns the agent object.

## Path parameters

- `agent_id: string`

  Unique identifier of the agent to archive.
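
A malformed ID can be caught locally before a request is signed. This minimal sketch reuses the pattern documented for the returned `id` field and assumes the path parameter follows the same format. The helper name `is_agent_id` is hypothetical.

```bash
# Hypothetical helper: succeeds when $1 matches the documented `id` pattern.
# Assumption: `agent_id` uses the same format as the returned `id`.
is_agent_id() {
  # LC_ALL=C keeps the character ranges strictly ASCII.
  printf '%s\n' "$1" |
    LC_ALL=C grep -Eq '^agent_(local_)?01[1-9A-HJ-NP-Za-km-z]{22}$'
}

is_agent_id "agent_011CZkYpogX7uDKUyvBTophP" && echo "well-formed"  # prints "well-formed"
```

The character class excludes `0`, `I`, `O`, and `l` from the last 22 characters. A match only confirms the format, not that the agent exists.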

## Headers

- `"anthropic-version": optional string`

  The version of the Claude API you want to use.

  See [versioning and version history](https://platform.claude.com/docs/en/api/versioning?sdk=http) for details.

- `"anthropic-beta": optional array of AnthropicBeta`

  This endpoint is in beta: requests must send `managed-agents-2026-04-01` in this header.

  - `string`

  - `"computer-use-2024-10-22"`

  - `"computer-use-2025-01-24"`

  - `"output-128k-2025-02-19"`

  - `"mcp-client-2025-04-04"`

  - `"mcp-client-2025-11-20"`

  - `"dev-full-thinking-2025-05-14"`

  - `"interleaved-thinking-2025-05-14"`

  - `"code-execution-2025-05-22"`

  - `"context-1m-2025-08-07"`

  - `"context-management-2025-06-27"`

  - `"model-context-window-exceeded-2025-08-26"`

  - `"fast-mode-2026-02-01"`

  - `"output-300k-2026-03-24"`

  - `"user-profiles-2026-03-24"`

  - `"user-profiles-2026-08-18"`

  - `"user-profiles-2026-09-04"`

  - `"advisor-tool-2026-03-01"`

  - `"managed-agents-2026-04-01"`

  - `"dreaming-2026-04-21"`

  - `"thinking-token-count-2026-05-13"`

  - `"server-side-fallback-2026-06-01"`

  - `"server-side-fallback-2026-07-01"`

  - `"fallback-credit-2026-06-01"`

  - `"fallback-credit-2026-07-01"`

  - `"agent-memory-2026-07-22"`

  - `"mid-conversation-tool-changes-2026-07-01"`

  - `"compact-2026-01-12"`

  - `"computer-use-2025-11-24"`

  - `"mcp-tunnels-2026-06-22"`

  - `"structured-outputs-2025-11-13"`

  - `"task-budgets-2026-03-13"`

  - `"thinking-display-updates-2026-08-18"`

  - `"mid-conversation-output-config-2026-07-01"`

  - `"thinking-binding-controls-2026-08-01"`

  - `"mid-conversation-system-clear-at-2026-08-21"`

  - `"compact-2026-09-04"`

  - `"inline-tools-2026-09-15"`

  - `"mcp-client-2026-09-15"`

  - `"ce-plugins-2026-09-01"`

  - `"spend-limit-reads-2026-09-26"`

  - `"telemetry-destinations-2026-08-11"`

  - `"webhooks-2026-10-07"`

  - `"admin-user-sign-out-2026-10-08"`

  - `"message-threads-2026-08-12"`

  - `"analytics-usage-cost-2026-08-24"`

  - `"experimental-claude-tag-2026-10-21"`

  - `"admin-ip-allowlist-2026-10-22"`

  - `"ce-claude-code-managed-settings-2026-10-06"`

  - `"ce-connectors-2026-09-16"`

  - `"ce-project-tags-2026-10-09"`

  - `"efs-2026-10-01"`

  - `"google-managed-data-controls-2026-09-01"`

  - `"mcp-client-2026-11-21"`

  - `"platform-efs-attestation-2026-11-05"`

  - `"resumption-2026-10-08"`

  - `"thinking-display-titles-2026-12-01"`

  - `"user-profiles-billing-2026-10-01"`
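
Because `anthropic-beta` is an array with one required entry, a script may want to guarantee that entry is always sent. A minimal sketch, assuming multiple values are joined with commas in a single header; the helper name `beta_header` is hypothetical, and the extra beta is only an illustration.

```bash
# Hypothetical helper: prints an anthropic-beta header that always includes
# the required beta, followed by any extra betas passed as arguments.
# Assumption: array values are comma-separated in one header.
beta_header() {
  local required='managed-agents-2026-04-01'
  local value="$required"
  local beta
  for beta in "$@"; do
    # Skip the required value so it is not listed twice.
    if [ "$beta" != "$required" ]; then
      value="$value,$beta"
    fi
  done
  printf 'anthropic-beta: %s\n' "$value"
}

beta_header agent-memory-2026-07-22
# prints "anthropic-beta: managed-agents-2026-04-01,agent-memory-2026-07-22"
```

The output can be passed to curl as `-H "$(beta_header)"`.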

## Returns

- `BetaManagedAgentsBedrockAgent object`

  A Managed Agents `agent` on Amazon Bedrock.

  - `type: "agent"`

  - `id: string`

    Unique identifier of the agent.

    pattern: ^agent_(local_)?01[1-9A-HJ-NP-Za-km-z]{22}$

  - `archived_at: string or null`

    When the agent was archived. Null if not archived.

    format: date-time

  - `created_at: string`

    When version 1 was created. The same on every version.

    format: date-time

  - `created_by: BetaManagedAgentsCallerIdentity or null`

    The caller that created the agent. The same on every version. Null when no creator was recorded.

    - `BetaManagedAgentsPersonActor object`

      A person who signed in through an identity provider.

      - `type: "person_actor"`

      - `issuer: string`

        The person's identity provider.

        maxLength: 512

      - `subject: string`

        The person's subject at that identity provider.

        maxLength: 1024

    - `BetaManagedAgentsRoleActor object`

      An IAM role.

      - `type: "role_actor"`

      - `arn: string`

        The IAM role's ARN.

        maxLength: 768

      - `role_id: string`

        The IAM role's unique ID.

        maxLength: 128

    - `BetaManagedAgentsIAMUserActor object`

      An IAM user.

      - `type: "iam_user_actor"`

      - `arn: string`

        The IAM user's ARN at the time of the request. Renaming the user changes its ARN but not its ID.

        maxLength: 768

      - `iam_user_id: string`

        The IAM user's unique ID.

        maxLength: 128

    - `BetaManagedAgentsRootUserActor object`

      The root user of an AWS account.

      - `type: "root_user_actor"`

      - `arn: string`

        The root user's ARN.

        maxLength: 768

  - `description: string or null`

    Description of what the agent does. Null until set.

  - `mcp_servers: array of BetaManagedAgentsGatewayMCPServer`

    MCP servers the agent connects to.

    - `BetaManagedAgentsAWSAgentCoreGatewayMCPServer object`

      An MCP server connection through an Amazon Bedrock AgentCore gateway, as returned in API responses.

      - `type: "aws_agentcore_gateway"`

      - `gateway_arn: string`

        ARN of the gateway.

      - `name: string`

        Unique name of this server, referenced by `mcp_toolset` configurations.

  - `metadata: map[string]`

    Arbitrary key-value metadata.

  - `model: BetaManagedAgentsModelConfig`

    Model the agent uses.

    - `id: BetaManagedAgentsModel`

      The model that powers the agent.

      See [models](https://docs.anthropic.com/en/docs/models-overview) for additional details and options.

      - `"claude-opus-5-6"`

        Powerful intelligence for coding, knowledge work, and long-running agents

      - `"claude-sonnet-5-6"`

        Efficient model for coding and agents

      - `"claude-fable-5-2"`

        Built for the most ambitious work in coding, enterprise workflows, and the sciences

      - `"claude-haiku-5-5"`

        Fastest model for high-volume, real-time tasks

      - `"claude-sonnet-5-5"`

        Efficient model for coding and agents

      - `"claude-opus-5-5"`

        Powerful intelligence for coding, knowledge work, and long-running agents

      - `"claude-fable-5-1"`

        Frontier intelligence for ambitious tasks across coding, scientific discovery, and enterprise workflows

      - `"claude-sonnet-5"`

        Efficient model for coding and agents

      - `"claude-fable-5"`

        Next generation of intelligence for the hardest knowledge work and coding problems

      - `"claude-opus-5"`

        Powerful intelligence for long-running agents and coding

      - `"claude-opus-4-8"`

        Powerful intelligence for long-running agents and coding

      - `"claude-opus-4-7"`

        Powerful intelligence for long-running agents and coding

      - `"claude-opus-4-6"`

        Powerful intelligence for long-running agents and coding

      - `"claude-sonnet-4-6"`

        Best combination of speed and intelligence

      - `"claude-haiku-4-5"`

      - `"claude-haiku-4-5-20251001"`

      - `"claude-opus-4-5"`

        **Deprecated**: Will reach end-of-life on January 22, 2027. Please migrate to `claude-opus-5-5`. Visit https://docs.anthropic.com/en/docs/resources/model-deprecations for more information.

        Powerful intelligence for long-running agents and coding

      - `"claude-opus-4-5-20251101"`

        **Deprecated**: Will reach end-of-life on January 22, 2027. Please migrate to `claude-opus-5-5`. Visit https://docs.anthropic.com/en/docs/resources/model-deprecations for more information.

        Powerful intelligence for long-running agents and coding

      - `string`

    - `effort: optional BetaManagedAgentsEffortLow or BetaManagedAgentsEffortMedium or BetaManagedAgentsEffortHigh or 2 more`

      How hard Claude works on each inference call, as an object whose `type` is one of `low`, `medium`, `high`, `xhigh`, or `max`. Always present; resolved to the per-model default at save time when not supplied.

      - `BetaManagedAgentsEffortLow object`

        Low effort. Favors latency over reasoning depth.

        - `type: "low"`

      - `BetaManagedAgentsEffortMedium object`

        Medium effort. Balances latency and reasoning depth.

        - `type: "medium"`

      - `BetaManagedAgentsEffortHigh object`

        High effort. Favors reasoning depth.

        - `type: "high"`

      - `BetaManagedAgentsEffortXHigh object`

        Extra-high effort. Not all models accept this level.

        - `type: "xhigh"`

      - `BetaManagedAgentsEffortMax object`

        Maximum effort. Favors reasoning depth over latency.

        - `type: "max"`

    - `inference_geo: optional string`

      Geographic region for model inference. When unset, requests fall back to the workspace's `default_inference_geo`.

    - `speed: optional "standard" or "fast"`

      Inference speed mode. `fast` provides significantly faster output token generation at premium pricing. Defaults to `standard`. Not all models support `fast`; invalid combinations are rejected at create time.

      - `"standard"`

      - `"fast"`

  - `multiagent: BetaManagedAgentsBedrockMultiagent or null`

    Multiagent orchestration configuration. Null when the agent is single-threaded.

    - `BetaManagedAgentsBedrockMultiagentCoordinator object`

      Resolved coordinator topology with a concrete agent roster.

      - `type: "coordinator"`

      - `agents: array of BetaManagedAgentsBedrockMultiagentRosterEntry`

        Agents the coordinator may spawn as session threads, each resolved to a specific version.

        - `BetaManagedAgentsAgentReference object`

          A resolved agent reference with a concrete version.

          - `type: "agent"`

          - `id: string`

          - `version: number`

            format: int32

  - `name: string`

    Human-readable name of the agent.

  - `resource_arn: string or null`

    ARN of the agent itself, not of an IAM role. It never changes. Null for an agent that was created without one.

    maxLength: 512

  - `skills: array of BetaManagedAgentsSandboxSkill`

    Folders of skills available to the agent.

    - `BetaManagedAgentsSandboxPathSkill object`

      A folder in the session's sandbox that contains skills, as returned in API responses.

      - `type: "sandbox_path"`

      - `path: string`

        Absolute path of the folder.

    - `BetaManagedAgentsS3MountSkill object`

      An S3 folder that contains skills, as returned in API responses.

      - `type: "s3_mount"`

      - `mount_path: string`

        Where the folder is mounted in the sandbox.

      - `region: string`

        AWS Region of the bucket.

      - `s3_uri: string`

        The S3 folder, with exactly one trailing `/`. `{session_id}` is returned as written.

  - `system: string or null`

    System prompt. Null until set.

  - `tools: array of BetaManagedAgentsBedrockAgentTool`

    Tool configurations available to the agent, with every default filled in.

    - `BetaManagedAgentsAgentToolset20260401 object`

      - `type: "agent_toolset_20260401"`

      - `configs: array of BetaManagedAgentsAgentToolConfig`

        - `BetaManagedAgentsBashToolConfig object`

          Configuration for the bash tool.

          - `type: "bash"`

          - `enabled: boolean`

          - `name: "bash"`

          - `permission_policy: BetaManagedAgentsAlwaysAllowPolicy or BetaManagedAgentsAlwaysAskPolicy or BetaManagedAgentsAutoPolicy`

            Permission policy for tool execution.

            - `BetaManagedAgentsAlwaysAllowPolicy object`

              Tool calls are automatically approved without user confirmation.

              - `type: "always_allow"`

            - `BetaManagedAgentsAlwaysAskPolicy object`

              Tool calls require user confirmation before execution.

              - `type: "always_ask"`

            - `BetaManagedAgentsAutoPolicy object`

              The server evaluates each tool call individually. Based on the tool, its input, and the session content so far, it allows calls it judges safe and denies calls it judges high-risk. When the server cannot reach a judgment, the call evaluates to ask or, for some causes, to deny, for example when the organization is out of credits or has reached a spend limit.

              - `type: "auto"`

        - `BetaManagedAgentsEditToolConfig object`

          Configuration for the edit tool.

          - `type: "edit"`

          - `enabled: boolean`

          - `name: "edit"`

          - `permission_policy: BetaManagedAgentsAlwaysAllowPolicy or BetaManagedAgentsAlwaysAskPolicy or BetaManagedAgentsAutoPolicy`

            Permission policy for tool execution.

            - `BetaManagedAgentsAlwaysAllowPolicy object`

              Tool calls are automatically approved without user confirmation.

            - `BetaManagedAgentsAlwaysAskPolicy object`

              Tool calls require user confirmation before execution.

            - `BetaManagedAgentsAutoPolicy object`

              The server evaluates each tool call individually. Based on the tool, its input, and the session content so far, it allows calls it judges safe and denies calls it judges high-risk. When the server cannot reach a judgment, the call evaluates to ask or, for some causes, to deny, for example when the organization is out of credits or has reached a spend limit.

        - `BetaManagedAgentsReadToolConfig object`

          Configuration for the read tool.

          - `type: "read"`

          - `enabled: boolean`

          - `name: "read"`

          - `permission_policy: BetaManagedAgentsAlwaysAllowPolicy or BetaManagedAgentsAlwaysAskPolicy or BetaManagedAgentsAutoPolicy`

            Permission policy for tool execution.

            - `BetaManagedAgentsAlwaysAllowPolicy object`

              Tool calls are automatically approved without user confirmation.

            - `BetaManagedAgentsAlwaysAskPolicy object`

              Tool calls require user confirmation before execution.

            - `BetaManagedAgentsAutoPolicy object`

              The server evaluates each tool call individually. Based on the tool, its input, and the session content so far, it allows calls it judges safe and denies calls it judges high-risk. When the server cannot reach a judgment, the call evaluates to ask or, for some causes, to deny, for example when the organization is out of credits or has reached a spend limit.

        - `BetaManagedAgentsWriteToolConfig object`

          Configuration for the write tool.

          - `type: "write"`

          - `enabled: boolean`

          - `name: "write"`

          - `permission_policy: BetaManagedAgentsAlwaysAllowPolicy or BetaManagedAgentsAlwaysAskPolicy or BetaManagedAgentsAutoPolicy`

            Permission policy for tool execution.

            - `BetaManagedAgentsAlwaysAllowPolicy object`

              Tool calls are automatically approved without user confirmation.

            - `BetaManagedAgentsAlwaysAskPolicy object`

              Tool calls require user confirmation before execution.

            - `BetaManagedAgentsAutoPolicy object`

              The server evaluates each tool call individually. Based on the tool, its input, and the session content so far, it allows calls it judges safe and denies calls it judges high-risk. When the server cannot reach a judgment, the call evaluates to ask or, for some causes, to deny, for example when the organization is out of credits or has reached a spend limit.

        - `BetaManagedAgentsGlobToolConfig object`

          Configuration for the glob tool.

          - `type: "glob"`

          - `enabled: boolean`

          - `name: "glob"`

          - `permission_policy: BetaManagedAgentsAlwaysAllowPolicy or BetaManagedAgentsAlwaysAskPolicy or BetaManagedAgentsAutoPolicy`

            Permission policy for tool execution.

            - `BetaManagedAgentsAlwaysAllowPolicy object`

              Tool calls are automatically approved without user confirmation.

            - `BetaManagedAgentsAlwaysAskPolicy object`

              Tool calls require user confirmation before execution.

            - `BetaManagedAgentsAutoPolicy object`

              The server evaluates each tool call individually. Based on the tool, its input, and the session content so far, it allows calls it judges safe and denies calls it judges high-risk. When the server cannot reach a judgment, the call evaluates to ask or, for some causes, to deny, for example when the organization is out of credits or has reached a spend limit.

        - `BetaManagedAgentsGrepToolConfig object`

          Configuration for the grep tool.

          - `type: "grep"`

          - `enabled: boolean`

          - `name: "grep"`

          - `permission_policy: BetaManagedAgentsAlwaysAllowPolicy or BetaManagedAgentsAlwaysAskPolicy or BetaManagedAgentsAutoPolicy`

            Permission policy for tool execution.

            - `BetaManagedAgentsAlwaysAllowPolicy object`

              Tool calls are automatically approved without user confirmation.

            - `BetaManagedAgentsAlwaysAskPolicy object`

              Tool calls require user confirmation before execution.

            - `BetaManagedAgentsAutoPolicy object`

              The server evaluates each tool call individually. Based on the tool, its input, and the session content so far, it allows calls it judges safe and denies calls it judges high-risk. When the server cannot reach a judgment, the call evaluates to ask or, for some causes, to deny, for example when the organization is out of credits or has reached a spend limit.

        - `BetaManagedAgentsWebFetchToolConfig object`

          Configuration for the `web_fetch` tool.

          - `type: "web_fetch"`

          - `enabled: boolean`

          - `name: "web_fetch"`

          - `permission_policy: BetaManagedAgentsAlwaysAllowPolicy or BetaManagedAgentsAlwaysAskPolicy or BetaManagedAgentsAutoPolicy`

            Permission policy for tool execution.

            - `BetaManagedAgentsAlwaysAllowPolicy object`

              Tool calls are automatically approved without user confirmation.

            - `BetaManagedAgentsAlwaysAskPolicy object`

              Tool calls require user confirmation before execution.

            - `BetaManagedAgentsAutoPolicy object`

              The server evaluates each tool call individually. Based on the tool, its input, and the session content so far, it allows calls it judges safe and denies calls it judges high-risk. When the server cannot reach a judgment, the call evaluates to ask or, for some causes, to deny, for example when the organization is out of credits or has reached a spend limit.

          - `url_sources: BetaManagedAgentsWebFetchURLSources or null`

            Which sources contribute URLs the tool may fetch, always in the object form. Null when not set, which allows every source.

            - `client_tool_results: BetaManagedAgentsWebFetchURLSourceToolFilter or null`

              Which custom tools' results contribute URLs that may be fetched. Null when not set, which allows every custom tool's results.

              - `BetaManagedAgentsWebFetchURLSourceAll object`

                Every URL from this source may be fetched. This is the default.

                - `type: "all"`

              - `BetaManagedAgentsWebFetchURLSourceNone object`

                This source contributes no URLs that may be fetched.

                - `type: "none"`

              - `BetaManagedAgentsWebFetchURLSourceOnly object`

                Only the named tools' results contribute URLs that may be fetched.

                - `type: "only"`

                - `tools: array of BetaManagedAgentsWebFetchURLSourceToolReference`

                  The tools whose results contribute. Between 1 and 128 entries, each with a different name. An empty list is rejected; use `none` to exclude every tool's results.

                  - `type: "tool_reference"`

                    Must be "tool_reference".

                  - `name: string`

                    Name of the tool. Matching is exact and case-sensitive.

                    minLength: 1, maxLength: 128

              - `BetaManagedAgentsWebFetchURLSourceExcept object`

                Every tool's results contribute URLs that may be fetched, except the named tools' results.

                - `type: "except"`

                - `tools: array of BetaManagedAgentsWebFetchURLSourceToolReference`

                  The tools whose results do not contribute. Between 1 and 128 entries, each with a different name. An empty list is rejected; use `all` to include every tool's results.

                  - `type: "tool_reference"`

                    Must be "tool_reference".

                  - `name: string`

                    Name of the tool. Matching is exact and case-sensitive.

                    minLength: 1, maxLength: 128

            - `server_tool_results: BetaManagedAgentsWebFetchURLSourceToolFilter or null`

              Which of the `web_search` and `web_fetch` tools' results contribute URLs that may be fetched. Null when not set, which allows both.

            - `user_input: BetaManagedAgentsWebFetchURLSourceUserInput or null`

              Whether URLs in the text of user messages may be fetched. Null when not set, which allows them.

              - `BetaManagedAgentsWebFetchURLSourceAll object`

                Every URL from this source may be fetched. This is the default.

              - `BetaManagedAgentsWebFetchURLSourceNone object`

                This source contributes no URLs that may be fetched.

          - `allowed_domains: optional array of string`

          - `blocked_domains: optional array of string`

          - `max_content_tokens: optional number or null`

            format: int32

        - `BetaManagedAgentsWebSearchToolConfig object`

          Configuration for the `web_search` tool.

          - `type: "web_search"`

          - `enabled: boolean`

          - `name: "web_search"`

          - `permission_policy: BetaManagedAgentsAlwaysAllowPolicy or BetaManagedAgentsAlwaysAskPolicy or BetaManagedAgentsAutoPolicy`

            Permission policy for tool execution.

            - `BetaManagedAgentsAlwaysAllowPolicy object`

              Tool calls are automatically approved without user confirmation.

            - `BetaManagedAgentsAlwaysAskPolicy object`

              Tool calls require user confirmation before execution.

            - `BetaManagedAgentsAutoPolicy object`

              The server evaluates each tool call individually. Based on the tool, its input, and the session content so far, it allows calls it judges safe and denies calls it judges high-risk. When the server cannot reach a judgment, the call evaluates to ask or, for some causes, to deny, for example when the organization is out of credits or has reached a spend limit.

          - `allowed_domains: optional array of string`

          - `blocked_domains: optional array of string`

          - `user_location: optional BetaManagedAgentsUserLocation or null`

            Approximate user location for search result localization.

            - `type: "approximate"`

              Location precision. Only "approximate" is supported.

            - `city: optional string or null`

              City name.

              minLength: 1, maxLength: 255

            - `country: optional string or null`

              Two-letter ISO 3166-1 country code, uppercase.

              pattern: ^[A-Z]{2}$

            - `region: optional string or null`

              Region or state name.

              minLength: 1, maxLength: 255

            - `timezone: optional string or null`

              IANA timezone identifier, e.g. "America/Los_Angeles".

              minLength: 1, maxLength: 255

      - `default_config: BetaManagedAgentsAgentToolsetDefaultConfig`

        Resolved default configuration for agent tools.

        - `enabled: boolean`

        - `permission_policy: BetaManagedAgentsAlwaysAllowPolicy or BetaManagedAgentsAlwaysAskPolicy or BetaManagedAgentsAutoPolicy`

          Permission policy for tool execution.

          - `BetaManagedAgentsAlwaysAllowPolicy object`

            Tool calls are automatically approved without user confirmation.

          - `BetaManagedAgentsAlwaysAskPolicy object`

            Tool calls require user confirmation before execution.

          - `BetaManagedAgentsAutoPolicy object`

            The server evaluates each tool call individually. Based on the tool, its input, and the session content so far, it allows calls it judges safe and denies calls it judges high-risk. When the server cannot reach a judgment, the call evaluates to ask or, for some causes, to deny, for example when the organization is out of credits or has reached a spend limit.

    - `BetaManagedAgentsMCPToolset object`

      - `type: "mcp_toolset"`

      - `configs: array of BetaManagedAgentsMCPToolConfig`

        - `enabled: boolean`

        - `name: string`

        - `permission_policy: BetaManagedAgentsAlwaysAllowPolicy or BetaManagedAgentsAlwaysAskPolicy or BetaManagedAgentsAutoPolicy`

          Permission policy for tool execution.

          - `BetaManagedAgentsAlwaysAllowPolicy object`

            Tool calls are automatically approved without user confirmation.

          - `BetaManagedAgentsAlwaysAskPolicy object`

            Tool calls require user confirmation before execution.

          - `BetaManagedAgentsAutoPolicy object`

            The server evaluates each tool call individually. Based on the tool, its input, and the session content so far, it allows calls it judges safe and denies calls it judges high-risk. When the server cannot reach a judgment, the call evaluates to ask or, for some causes, to deny, for example when the organization is out of credits or has reached a spend limit.

      - `default_config: BetaManagedAgentsMCPToolsetDefaultConfig`

        Resolved default configuration for all tools from an MCP server.

        - `enabled: boolean`

        - `permission_policy: BetaManagedAgentsAlwaysAllowPolicy or BetaManagedAgentsAlwaysAskPolicy or BetaManagedAgentsAutoPolicy`

          Permission policy for tool execution.

          - `BetaManagedAgentsAlwaysAllowPolicy object`

            Tool calls are automatically approved without user confirmation.

          - `BetaManagedAgentsAlwaysAskPolicy object`

            Tool calls require user confirmation before execution.

          - `BetaManagedAgentsAutoPolicy object`

            The server evaluates each tool call individually. Based on the tool, its input, and the session content so far, it allows calls it judges safe and denies calls it judges high-risk. When the server cannot reach a judgment, the call evaluates to ask or, for some causes, to deny, for example when the organization is out of credits or has reached a spend limit.

      - `mcp_server_name: string`

    - `BetaManagedAgentsCustomTool object`

      A custom tool, as returned in API responses.

      - `type: "custom"`

      - `description: string`

      - `input_schema: BetaManagedAgentsCustomToolInputSchema`

        JSON Schema for custom tool input parameters.

        - `type: "object"`

        - `properties: optional map[unknown] or null`

        - `required: optional array of string or null`

      - `name: string`

      - `permission_policy: optional BetaManagedAgentsAlwaysAllowPolicy or BetaManagedAgentsAlwaysAskPolicy or BetaManagedAgentsAutoPolicy`

        Permission policy for this tool. Can be absent when none was set, which is equivalent to `always_allow`.

        - `BetaManagedAgentsAlwaysAllowPolicy object`

          Tool calls are automatically approved without user confirmation.

        - `BetaManagedAgentsAlwaysAskPolicy object`

          Tool calls require user confirmation before execution.

        - `BetaManagedAgentsAutoPolicy object`

          The server evaluates each tool call individually. Based on the tool, its input, and the session content so far, it allows calls it judges safe and denies calls it judges high-risk. When the server cannot reach a judgment, the call evaluates to ask or, for some causes, to deny, for example when the organization is out of credits or has reached a spend limit.

    - `BetaManagedAgentsMemoryToolset20261030 object`

      The memory toolset of an agent, with every default filled in.

      - `type: "memory_toolset_20261030"`

      - `configs: array of BetaManagedAgentsMemoryToolConfig`

        The entries the request sent, in the order they were sent. Empty if the request sent none.

        - `type: BetaManagedAgentsMemoryToolName`

          The same value as `name`.

          - `"memory_list"`

          - `"memory_read"`

          - `"memory_search"`

          - `"memory_write"`

          - `"memory_str_replace"`

          - `"memory_append"`

          - `"memory_delete"`

        - `enabled: boolean`

        - `name: BetaManagedAgentsMemoryToolName`

          Memory tool identifier. `memory_list`, `memory_read`, and `memory_search` are read operations. `memory_write`, `memory_str_replace`, `memory_append`, and `memory_delete` are write operations.

        - `permission_policy: BetaManagedAgentsAlwaysAllowPolicy or BetaManagedAgentsAlwaysAskPolicy or BetaManagedAgentsAutoPolicy`

          Permission policy for tool execution.

          - `BetaManagedAgentsAlwaysAllowPolicy object`

            Tool calls are automatically approved without user confirmation.

          - `BetaManagedAgentsAlwaysAskPolicy object`

            Tool calls require user confirmation before execution.

          - `BetaManagedAgentsAutoPolicy object`

            The server evaluates each tool call individually. Based on the tool, its input, and the session content so far, it allows calls it judges safe and denies calls it judges high-risk. When the server cannot reach a judgment, the call evaluates to ask or, for some causes, to deny, for example when the organization is out of credits or has reached a spend limit.

      - `default_config: BetaManagedAgentsAgentToolsetDefaultConfig`

        Resolved default configuration for agent tools.

  - `updated_at: string`

    When this version was written.

    format: date-time

  - `version: number`

    The agent's current version. Starts at 1 and increments when an update changes the agent.

    format: int32

  - `execution_identity: optional BetaManagedAgentsBedrockExecutionIdentity or null`

    The IAM role that a session of this agent can assume when its create-session request names no role (see the `execution_identity` description on create session), as an object: `{"type": "aws_role", "role_arn": "<role ARN>"}`. This field does not restrict which roles the agent's sessions can use: a create-session request can name a different role. It is not the execution role of the session's sandbox. Null only for an agent stored with no role, a state that no request can create.

    - `BetaManagedAgentsAWSRoleExecutionIdentity object`

      An AWS IAM role principal, as returned in API responses.

      - `type: "aws_role"`

      - `role_arn: string`

        The IAM role's ARN.
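
The four `url_sources` tool filter types above (`all`, `none`, `only`, `except`) can be read as a single membership test. This sketch restates the documented rules on the client side and is not the server's implementation. The helper name `url_source_allows` and the use of the literal word `null` for an unset filter are assumptions made for illustration.

```bash
# Hypothetical helper: succeeds when TOOL's results may contribute URLs.
# Usage: url_source_allows FILTER_TYPE TOOL [LISTED_TOOL...]
url_source_allows() {
  local filter_type="$1"
  local tool="$2"
  local listed=no
  local name
  shift 2
  for name in "$@"; do
    # Names are compared exactly, so case matters.
    if [ "$name" = "$tool" ]; then listed=yes; fi
  done
  case "$filter_type" in
    all | null) return 0 ;;           # "null" stands in for an unset filter
    none) return 1 ;;
    only) [ "$listed" = yes ] ;;      # allowed only when named
    except) [ "$listed" = no ] ;;     # allowed unless named
    *) echo "unknown filter type: $filter_type" >&2; return 2 ;;
  esac
}

url_source_allows only web_search web_search && echo allowed  # prints "allowed"
url_source_allows only Web_Search web_search || echo blocked  # prints "blocked"
```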

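The `permission_policy` types described above map to three outcomes: allow, ask, and deny. A rough sketch of that mapping follows. The real judgment happens on the server; the helper name `resolve_permission` and the verdict labels (`safe`, `high_risk`, `out_of_credits`, `spend_limit`) are hypothetical and are not API values.

```bash
# Hypothetical helper: prints allow, ask, or deny.
# $1: policy type (empty models a custom tool with no policy set)
# $2: hypothetical label for the server's verdict, used only by "auto"
resolve_permission() {
  case "${1:-always_allow}" in
    always_allow) echo allow ;;
    always_ask) echo ask ;;
    auto)
      case "${2:-}" in
        safe) echo allow ;;
        high_risk) echo deny ;;
        # No judgment reached, for a cause documented to deny.
        out_of_credits | spend_limit) echo deny ;;
        # No judgment reached: evaluates to ask, or for some causes to deny.
        *) echo ask ;;
      esac
      ;;
    *) echo "unknown policy type: $1" >&2; return 2 ;;
  esac
}

resolve_permission auto high_risk  # prints "deny"
```

The two deny causes are the documented examples, so the server may deny undecided calls for other causes as well.
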
## Example

```bash
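# Requires curl 7.75.0 or later for --aws-sigv4, plus AWS_REGION, AGENT_ID,
# and AWS credentials in the environment.
curl "https://bedrock.$AWS_REGION.amazonaws.com/anthropic/v1/agents/$AGENT_ID/archive" \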
    -X POST \
    -H 'anthropic-version: 2026-10-21' \
    -H 'anthropic-beta: managed-agents-2026-04-01' \
    --aws-sigv4 "aws:amz:$AWS_REGION:bedrock" \
    --user "$AWS_ACCESS_KEY_ID:$AWS_SECRET_ACCESS_KEY" \
    -H "x-amz-security-token: $AWS_SESSION_TOKEN"
```
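
In a script, it helps to fail on HTTP errors and to send the session token only when temporary credentials supply one. One way to wrap the same request is sketched here; the function name `archive_agent` is hypothetical, and the sketch assumes curl 7.76.0 or later for `--fail-with-body`.

```bash
# Hypothetical wrapper: archives the agent whose ID is $1 and prints the response.
# Assumption: curl 7.76.0 or later is installed.
archive_agent() {
  # Abort early when a required variable is unset or empty.
  : "${AWS_REGION:?}" "${AWS_ACCESS_KEY_ID:?}" "${AWS_SECRET_ACCESS_KEY:?}"

  # --fail-with-body exits non-zero on HTTP 400 or above but still prints the body.
  # The token header is added only when AWS_SESSION_TOKEN is non-empty.
  curl --silent --show-error --fail-with-body \
    "https://bedrock.$AWS_REGION.amazonaws.com/anthropic/v1/agents/$1/archive" \
    -X POST \
    -H 'anthropic-version: 2026-10-21' \
    -H 'anthropic-beta: managed-agents-2026-04-01' \
    --aws-sigv4 "aws:amz:$AWS_REGION:bedrock" \
    --user "$AWS_ACCESS_KEY_ID:$AWS_SECRET_ACCESS_KEY" \
    ${AWS_SESSION_TOKEN:+-H "x-amz-security-token: $AWS_SESSION_TOKEN"}
}
```

For example, `archive_agent "$AGENT_ID" > agent.json` saves the response body and leaves a non-zero exit status if the request fails.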

### Response (200)

```json
{
  "id": "agent_011CZkYpogX7uDKUyvBTophP",
  "archived_at": null,
  "created_at": "2026-03-15T10:00:00Z",
  "created_by": {
    "arn": "arn:aws:iam::111122223333:role/ExampleRole",
    "role_id": "AROAEXAMPLEID",
    "type": "role_actor"
  },
  "description": "A general-purpose starter agent.",
  "mcp_servers": [
    {
      "gateway_arn": "arn:aws:bedrock-agentcore:us-east-1:111122223333:gateway/example-gateway-a1b2c3d4e5",
      "name": "example-mcp",
      "type": "aws_agentcore_gateway"
    }
  ],
  "metadata": {
    "foo": "bar"
  },
  "model": {
    "id": "us.anthropic.claude-sonnet-5-5",
    "effort": {
      "type": "low"
    },
    "inference_geo": "inference_geo",
    "speed": "standard"
  },
  "multiagent": null,
  "name": "My First Agent",
  "resource_arn": null,
  "skills": [
    {
      "path": "/workspace/skills",
      "type": "sandbox_path"
    }
  ],
  "system": "You are a general-purpose agent that can research, write code, run commands, and use connected tools to complete the user's task end to end.",
  "tools": [
    {
      "configs": [],
      "default_config": {
        "enabled": true,
        "permission_policy": {
          "type": "always_ask"
        }
      },
      "type": "agent_toolset_20260401"
    },
    {
      "configs": [],
      "default_config": {
        "enabled": true,
        "permission_policy": {
          "type": "always_ask"
        }
      },
      "mcp_server_name": "example-mcp",
      "type": "mcp_toolset"
    }
  ],
  "type": "agent",
  "updated_at": "2026-03-15T10:00:00Z",
  "version": 1,
  "execution_identity": {
    "role_arn": "arn:aws:iam::111122223333:role/ExampleAgentRole",
    "type": "aws_role"
  }
}
```
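
Since `archived_at` is null for an agent that is not archived, a caller can check that field to confirm the archived state. A minimal, dependency-free sketch; the helper name `is_archived` is hypothetical, and it assumes no other key named `archived_at` (for example in `metadata`) appears in the response.

```bash
# Hypothetical helper: reads an agent JSON object on stdin and succeeds when
# archived_at holds a string (a timestamp) rather than null.
# Assumption: archived_at appears only as the top-level field.
is_archived() {
  grep -Eq '"archived_at"[[:space:]]*:[[:space:]]*"'
}

# Illustrative input, not a real response.
echo '{"archived_at": null}' | is_archived || echo "not archived"  # prints "not archived"
```

Where `jq` is available, `jq -e '.archived_at != null'` reads the top-level field directly and avoids that assumption.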