---
title: Archive Agent
url: https://platform.claude.com/docs/en/api/beta/agents/archive
---

# Archive Agent

See the [Amazon Bedrock version](/docs/en/api/http/beta/bedrock/agents/archive.md) of this page.

**POST** `/v1/agents/{agent_id}/archive`

Archives the agent identified by `agent_id` and returns the agent object.

## Path parameters

- `agent_id: string`

  Unique identifier of the agent to archive.
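
A minimal sketch of substituting `agent_id` into the request path. The helper name `archive_path` is hypothetical, and the empty-value check is a client-side assumption rather than documented API behavior. The ID is taken from the sample response on this page.

```bash
# Hypothetical helper: prints the request path for a given agent ID.
archive_path() {
  local agent_id="$1"
  # Assumption: fail early instead of requesting /v1/agents//archive.
  if [ -z "$agent_id" ]; then
    echo "agent_id is required" >&2
    return 1
  fi
  printf '/v1/agents/%s/archive\n' "$agent_id"
}

archive_path agent_011CZkYpogX7uDKUyvBTophP
# prints /v1/agents/agent_011CZkYpogX7uDKUyvBTophP/archive
```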

## Headers

- `"anthropic-version": optional string`

  The version of the Claude API you want to use.

  See [API versioning and version history](https://platform.claude.com/docs/en/api/versioning?sdk=http) for details.

- `"anthropic-beta": optional array of AnthropicBeta`

  Although the header is typed as optional, this endpoint is in beta: requests must include `managed-agents-2026-04-01` in this header.

  - `string`

  - `"computer-use-2024-10-22"`

  - `"computer-use-2025-01-24"`

  - `"output-128k-2025-02-19"`

  - `"mcp-client-2025-04-04"`

  - `"mcp-client-2025-11-20"`

  - `"dev-full-thinking-2025-05-14"`

  - `"interleaved-thinking-2025-05-14"`

  - `"code-execution-2025-05-22"`

  - `"context-1m-2025-08-07"`

  - `"context-management-2025-06-27"`

  - `"model-context-window-exceeded-2025-08-26"`

  - `"fast-mode-2026-02-01"`

  - `"output-300k-2026-03-24"`

  - `"user-profiles-2026-03-24"`

  - `"user-profiles-2026-08-18"`

  - `"user-profiles-2026-09-04"`

  - `"advisor-tool-2026-03-01"`

  - `"managed-agents-2026-04-01"`

  - `"dreaming-2026-04-21"`

  - `"thinking-token-count-2026-05-13"`

  - `"server-side-fallback-2026-06-01"`

  - `"server-side-fallback-2026-07-01"`

  - `"fallback-credit-2026-06-01"`

  - `"fallback-credit-2026-07-01"`

  - `"agent-memory-2026-07-22"`

  - `"mid-conversation-tool-changes-2026-07-01"`

  - `"compact-2026-01-12"`

  - `"computer-use-2025-11-24"`

  - `"mcp-tunnels-2026-06-22"`

  - `"structured-outputs-2025-11-13"`

  - `"task-budgets-2026-03-13"`

  - `"thinking-display-updates-2026-08-18"`

  - `"mid-conversation-output-config-2026-07-01"`

  - `"thinking-binding-controls-2026-08-01"`

  - `"mid-conversation-system-clear-at-2026-08-21"`

  - `"compact-2026-09-04"`

  - `"inline-tools-2026-09-15"`

  - `"mcp-client-2026-09-15"`

  - `"ce-plugins-2026-09-01"`

  - `"spend-limit-reads-2026-09-26"`

  - `"telemetry-destinations-2026-08-11"`

  - `"webhooks-2026-10-07"`

  - `"admin-user-sign-out-2026-10-08"`

  - `"message-threads-2026-08-12"`

  - `"analytics-usage-cost-2026-08-24"`

  - `"experimental-claude-tag-2026-10-21"`

  - `"admin-ip-allowlist-2026-10-22"`

  - `"ce-claude-code-managed-settings-2026-10-06"`

  - `"ce-connectors-2026-09-16"`

  - `"ce-project-tags-2026-10-09"`

  - `"efs-2026-10-01"`

  - `"google-managed-data-controls-2026-09-01"`

  - `"mcp-client-2026-11-21"`

  - `"platform-efs-attestation-2026-11-05"`

  - `"resumption-2026-10-08"`

  - `"thinking-display-titles-2026-12-01"`

  - `"user-profiles-billing-2026-10-01"`

- `"anthropic-workspace-id": optional string`

  Optional header to select the Workspace for this request. The value is a Workspace ID (for example, `wrkspc_011CZkZaBF1tNoB5wlCeusgy`).

  Only needed for credentials that can act on more than one Workspace. A credential that belongs to a specific Workspace may omit it; if sent, it must match that Workspace.
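
The header rules above can be sketched as a small function that always sends the required beta and adds the Workspace header only when one is set. `build_headers` and `WORKSPACE_ID` are hypothetical names, the version value is copied from this page's examples, and joining several betas with commas is an assumption.

```bash
# Hypothetical helper: prints one header per line.
# Any arguments are treated as additional beta names.
build_headers() {
  local betas="managed-agents-2026-04-01" # required for this endpoint
  local extra
  for extra in "$@"; do
    betas="$betas,$extra" # assumption: multiple betas are comma-separated
  done

  printf '%s\n' "anthropic-version: 2026-10-21" "anthropic-beta: $betas"

  # Only credentials that can act on several Workspaces need this header.
  if [ -n "${WORKSPACE_ID:-}" ]; then
    printf '%s\n' "anthropic-workspace-id: $WORKSPACE_ID"
  fi
}
```

With curl 7.55.0 or later, the output can be passed as a header file: `curl -H @<(build_headers) ...`.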

## Returns

- `BetaManagedAgentsAgent object`

  A Managed Agents `agent`.

  - `type: "agent"`

  - `id: string`

  - `archived_at: string or null`

    When the agent was archived. Null if not archived.

    format: date-time

  - `created_at: string`

    When the agent was created, as an RFC 3339 timestamp.

    format: date-time

  - `description: string or null`

  - `execution_identity: BetaManagedAgentsExecutionIdentity`

    Execution principal for runs of this agent. Always present; `{"type": "service_account"}` when runs carry no customer-named principal.

    - `BetaManagedAgentsAWSRoleExecutionIdentity object`

      An AWS IAM role principal as returned in API responses.

      - `type: "aws_role"`

      - `role_arn: string`

        The IAM role's ARN.

    - `BetaManagedAgentsServiceAccountExecutionIdentity object`

      The Anthropic-managed service account as returned in API responses.

      - `type: "service_account"`

  - `mcp_servers: array of BetaManagedAgentsMCPServerURLDefinition`

    - `type: "url"`

    - `name: string`

    - `url: string`

  - `metadata: map[string]`

  - `model: BetaManagedAgentsModelConfig`

    Model identifier and configuration.

    - `id: BetaManagedAgentsModel`

      The model that will power your agent.

      See [models](https://docs.anthropic.com/en/docs/models-overview) for additional details and options.

      - `"claude-opus-5-6"`

        Powerful intelligence for coding, knowledge work, and long-running agents

      - `"claude-sonnet-5-6"`

        Efficient model for coding and agents

      - `"claude-fable-5-2"`

        Built for the most ambitious work in coding, enterprise workflows, and the sciences

      - `"claude-haiku-5-5"`

        Fastest model for high-volume, real-time tasks

      - `"claude-sonnet-5-5"`

        Efficient model for coding and agents

      - `"claude-opus-5-5"`

        Powerful intelligence for coding, knowledge work, and long-running agents

      - `"claude-fable-5-1"`

        Frontier intelligence for ambitious tasks across coding, scientific discovery, and enterprise workflows

      - `"claude-sonnet-5"`

        Efficient model for coding and agents

      - `"claude-fable-5"`

        Next generation of intelligence for the hardest knowledge work and coding problems

      - `"claude-opus-5"`

        Powerful intelligence for long-running agents and coding

      - `"claude-opus-4-8"`

        Powerful intelligence for long-running agents and coding

      - `"claude-opus-4-7"`

        Powerful intelligence for long-running agents and coding

      - `"claude-opus-4-6"`

        Powerful intelligence for long-running agents and coding

      - `"claude-sonnet-4-6"`

        Best combination of speed and intelligence

      - `"claude-haiku-4-5"`

      - `"claude-haiku-4-5-20251001"`

      - `"claude-opus-4-5"`

        **Deprecated**: Will reach end-of-life on January 22, 2027. Please migrate to `claude-opus-5-5`. See [model deprecations](https://docs.anthropic.com/en/docs/resources/model-deprecations) for more information.

        Powerful intelligence for long-running agents and coding

      - `"claude-opus-4-5-20251101"`

        **Deprecated**: Will reach end-of-life on January 22, 2027. Please migrate to `claude-opus-5-5`. See [model deprecations](https://docs.anthropic.com/en/docs/resources/model-deprecations) for more information.

        Powerful intelligence for long-running agents and coding

      - `string`

    - `effort: optional BetaManagedAgentsEffortLow or BetaManagedAgentsEffortMedium or BetaManagedAgentsEffortHigh or 2 more`

      How hard Claude works on each inference call. One of `low`, `medium`, `high`, `xhigh`, or `max`. Always present in responses: when no value is supplied, it is resolved to the per-model default at save time.

      - `BetaManagedAgentsEffortLow object`

        Low effort. Favors latency over reasoning depth.

        - `type: "low"`

      - `BetaManagedAgentsEffortMedium object`

        Medium effort. Balances latency and reasoning depth.

        - `type: "medium"`

      - `BetaManagedAgentsEffortHigh object`

        High effort. Favors reasoning depth.

        - `type: "high"`

      - `BetaManagedAgentsEffortXHigh object`

        Extra-high effort. Not all models accept this level.

        - `type: "xhigh"`

      - `BetaManagedAgentsEffortMax object`

        Maximum effort. Favors reasoning depth over latency.

        - `type: "max"`

    - `inference_geo: optional string`

      Geographic region for model inference. When unset, requests fall back to the workspace's `default_inference_geo`.

    - `speed: optional "standard" or "fast"`

      Inference speed mode. `fast` provides significantly faster output token generation at premium pricing. Defaults to `standard`. Not all models support `fast`; invalid combinations are rejected at create time.

      - `"standard"`

      - `"fast"`

  - `multiagent: BetaManagedAgentsMultiagent or null`

    Multiagent orchestration configuration. Null when the agent is single-threaded.

    - `BetaManagedAgentsMultiagentCoordinator object`

      Resolved coordinator topology with a concrete agent roster.

      - `type: "coordinator"`

      - `agents: array of BetaManagedAgentsAgentReference or BetaManagedAgentsAdvisor`

        Agents the coordinator may spawn as session threads, each resolved to a specific version.

        - `BetaManagedAgentsAgentReference object`

          A resolved agent reference with a concrete version.

          - `type: "agent"`

          - `id: string`

          - `version: number`

            format: int32

        - `BetaManagedAgentsAdvisor object`

          Platform advisor roster entry: a model the session's primary thread may consult mid-turn.

          - `type: "advisor"`

          - `model: string`

            The advisor model ID.

    - `BetaManagedAgentsMultiagent20261001 object`

      Resolved multiagent configuration with three members (`advisor`, `subagents`, and `workflows`), each enabled or disabled independently.

      - `type: "multiagent_20261001"`

      - `advisor: BetaManagedAgentsMultiagentAdvisor`

        Whether the session's primary thread can consult an advisor model.

        - `BetaManagedAgentsMultiagentAdvisorEnabled object`

          The session's primary thread can consult `model` mid-turn.

          - `type: "enabled"`

          - `model: string`

            The advisor model ID.

        - `BetaManagedAgentsMultiagentAdvisorDisabled object`

          The agent has no advisor.

          - `type: "disabled"`

      - `subagents: BetaManagedAgentsMultiagentSubagents`

        Whether the agent can spawn session threads.

        - `BetaManagedAgentsMultiagentSubagentsEnabled object`

          The agent can spawn session threads.

          - `type: "enabled"`

          - `inline_agents: BetaManagedAgentsMultiagentInlineAgents`

            Whether the agent can define inline agents, which are not saved, when it spawns session threads.

            - `BetaManagedAgentsMultiagentInlineAgentsEnabled object`

              The agent can define inline agents.

              - `type: "enabled"`

            - `BetaManagedAgentsMultiagentInlineAgentsDisabled object`

              The agent cannot define inline agents.

              - `type: "disabled"`

          - `predefined_agents: array of BetaManagedAgentsAgentReference`

            Saved agents that this agent can spawn as session threads, each resolved to a specific version.

            - `type: "agent"`

            - `id: string`

            - `version: number`

              format: int32

        - `BetaManagedAgentsMultiagentSubagentsDisabled object`

          The agent cannot spawn session threads.

          - `type: "disabled"`

      - `workflows: BetaManagedAgentsMultiagentWorkflows`

        Whether the agent can start workflow runs.

        - `BetaManagedAgentsMultiagentWorkflowsEnabled object`

          The agent can start workflow runs.

          - `type: "enabled"`

          - `inline_agents: BetaManagedAgentsMultiagentInlineAgents`

            Whether a run's plan can define inline agents, which are not saved.

          - `predefined_agents: array of BetaManagedAgentsAgentReference`

            Saved agents that a run's plan can use, each resolved to a specific version.

            - `type: "agent"`

            - `id: string`

            - `version: number`

              format: int32

        - `BetaManagedAgentsMultiagentWorkflowsDisabled object`

          The agent cannot start workflow runs.

          - `type: "disabled"`

  - `name: string`

  - `skills: array of BetaManagedAgentsAnthropicSkill or BetaManagedAgentsCustomSkill`

    - `BetaManagedAgentsAnthropicSkill object`

      A resolved Anthropic-managed skill.

      - `type: "anthropic"`

      - `skill_id: string`

      - `version: string`

    - `BetaManagedAgentsCustomSkill object`

      A resolved user-created custom skill.

      - `type: "custom"`

      - `skill_id: string`

      - `version: string`

  - `system: string or null`

  - `tools: array of BetaManagedAgentsAgentToolset20260401 or BetaManagedAgentsMCPToolset or BetaManagedAgentsCustomTool`

    - `BetaManagedAgentsAgentToolset20260401 object`

      - `type: "agent_toolset_20260401"`

      - `configs: array of BetaManagedAgentsAgentToolConfig`

        - `BetaManagedAgentsBashToolConfig object`

          Configuration for the bash tool.

          - `type: "bash"`

          - `enabled: boolean`

          - `name: "bash"`

          - `permission_policy: BetaManagedAgentsAlwaysAllowPolicy or BetaManagedAgentsAlwaysAskPolicy or BetaManagedAgentsAutoPolicy`

            Permission policy for tool execution.

            - `BetaManagedAgentsAlwaysAllowPolicy object`

              Tool calls are automatically approved without user confirmation.

              - `type: "always_allow"`

            - `BetaManagedAgentsAlwaysAskPolicy object`

              Tool calls require user confirmation before execution.

              - `type: "always_ask"`

            - `BetaManagedAgentsAutoPolicy object`

              The server decides each tool call individually, based on the tool, its input, and the session content so far. A call judged safe evaluates to allow; a call judged high-risk evaluates to deny. A call the server cannot judge evaluates to ask or, for some causes, to deny (for example, when the organization is out of credits or has reached a spend limit).

              - `type: "auto"`

        - `BetaManagedAgentsEditToolConfig object`

          Configuration for the edit tool.

          - `type: "edit"`

          - `enabled: boolean`

          - `name: "edit"`

          - `permission_policy: BetaManagedAgentsAlwaysAllowPolicy or BetaManagedAgentsAlwaysAskPolicy or BetaManagedAgentsAutoPolicy`

            Permission policy for tool execution.

            - `BetaManagedAgentsAlwaysAllowPolicy object`

              Tool calls are automatically approved without user confirmation.

            - `BetaManagedAgentsAlwaysAskPolicy object`

              Tool calls require user confirmation before execution.

            - `BetaManagedAgentsAutoPolicy object`

              The server decides each tool call individually, based on the tool, its input, and the session content so far. A call judged safe evaluates to allow; a call judged high-risk evaluates to deny. A call the server cannot judge evaluates to ask or, for some causes, to deny (for example, when the organization is out of credits or has reached a spend limit).

        - `BetaManagedAgentsReadToolConfig object`

          Configuration for the read tool.

          - `type: "read"`

          - `enabled: boolean`

          - `name: "read"`

          - `permission_policy: BetaManagedAgentsAlwaysAllowPolicy or BetaManagedAgentsAlwaysAskPolicy or BetaManagedAgentsAutoPolicy`

            Permission policy for tool execution.

            - `BetaManagedAgentsAlwaysAllowPolicy object`

              Tool calls are automatically approved without user confirmation.

            - `BetaManagedAgentsAlwaysAskPolicy object`

              Tool calls require user confirmation before execution.

            - `BetaManagedAgentsAutoPolicy object`

              The server decides each tool call individually, based on the tool, its input, and the session content so far. A call judged safe evaluates to allow; a call judged high-risk evaluates to deny. A call the server cannot judge evaluates to ask or, for some causes, to deny (for example, when the organization is out of credits or has reached a spend limit).

        - `BetaManagedAgentsWriteToolConfig object`

          Configuration for the write tool.

          - `type: "write"`

          - `enabled: boolean`

          - `name: "write"`

          - `permission_policy: BetaManagedAgentsAlwaysAllowPolicy or BetaManagedAgentsAlwaysAskPolicy or BetaManagedAgentsAutoPolicy`

            Permission policy for tool execution.

            - `BetaManagedAgentsAlwaysAllowPolicy object`

              Tool calls are automatically approved without user confirmation.

            - `BetaManagedAgentsAlwaysAskPolicy object`

              Tool calls require user confirmation before execution.

            - `BetaManagedAgentsAutoPolicy object`

              The server decides each tool call individually, based on the tool, its input, and the session content so far. A call judged safe evaluates to allow; a call judged high-risk evaluates to deny. A call the server cannot judge evaluates to ask or, for some causes, to deny (for example, when the organization is out of credits or has reached a spend limit).

        - `BetaManagedAgentsGlobToolConfig object`

          Configuration for the glob tool.

          - `type: "glob"`

          - `enabled: boolean`

          - `name: "glob"`

          - `permission_policy: BetaManagedAgentsAlwaysAllowPolicy or BetaManagedAgentsAlwaysAskPolicy or BetaManagedAgentsAutoPolicy`

            Permission policy for tool execution.

            - `BetaManagedAgentsAlwaysAllowPolicy object`

              Tool calls are automatically approved without user confirmation.

            - `BetaManagedAgentsAlwaysAskPolicy object`

              Tool calls require user confirmation before execution.

            - `BetaManagedAgentsAutoPolicy object`

              The server decides each tool call individually, based on the tool, its input, and the session content so far. A call judged safe evaluates to allow; a call judged high-risk evaluates to deny. A call the server cannot judge evaluates to ask or, for some causes, to deny (for example, when the organization is out of credits or has reached a spend limit).

        - `BetaManagedAgentsGrepToolConfig object`

          Configuration for the grep tool.

          - `type: "grep"`

          - `enabled: boolean`

          - `name: "grep"`

          - `permission_policy: BetaManagedAgentsAlwaysAllowPolicy or BetaManagedAgentsAlwaysAskPolicy or BetaManagedAgentsAutoPolicy`

            Permission policy for tool execution.

            - `BetaManagedAgentsAlwaysAllowPolicy object`

              Tool calls are automatically approved without user confirmation.

            - `BetaManagedAgentsAlwaysAskPolicy object`

              Tool calls require user confirmation before execution.

            - `BetaManagedAgentsAutoPolicy object`

              The server decides each tool call individually, based on the tool, its input, and the session content so far. A call judged safe evaluates to allow; a call judged high-risk evaluates to deny. A call the server cannot judge evaluates to ask or, for some causes, to deny (for example, when the organization is out of credits or has reached a spend limit).

        - `BetaManagedAgentsWebFetchToolConfig object`

          Configuration for the `web_fetch` tool.

          - `type: "web_fetch"`

          - `enabled: boolean`

          - `name: "web_fetch"`

          - `permission_policy: BetaManagedAgentsAlwaysAllowPolicy or BetaManagedAgentsAlwaysAskPolicy or BetaManagedAgentsAutoPolicy`

            Permission policy for tool execution.

            - `BetaManagedAgentsAlwaysAllowPolicy object`

              Tool calls are automatically approved without user confirmation.

            - `BetaManagedAgentsAlwaysAskPolicy object`

              Tool calls require user confirmation before execution.

            - `BetaManagedAgentsAutoPolicy object`

              The server decides each tool call individually, based on the tool, its input, and the session content so far. A call judged safe evaluates to allow; a call judged high-risk evaluates to deny. A call the server cannot judge evaluates to ask or, for some causes, to deny (for example, when the organization is out of credits or has reached a spend limit).

          - `url_sources: BetaManagedAgentsWebFetchURLSources or null`

            Which sources contribute URLs the tool may fetch, always in the object form. Null when not set, which allows every source.

            - `client_tool_results: BetaManagedAgentsWebFetchURLSourceToolFilter or null`

              Which custom tools' results contribute URLs that may be fetched. Null when not set, which allows every custom tool's results.

              - `BetaManagedAgentsWebFetchURLSourceAll object`

                Every URL from this source may be fetched. This is the default.

                - `type: "all"`

              - `BetaManagedAgentsWebFetchURLSourceNone object`

                This source contributes no URLs that may be fetched.

                - `type: "none"`

              - `BetaManagedAgentsWebFetchURLSourceOnly object`

                Only the named tools' results contribute URLs that may be fetched.

                - `type: "only"`

                - `tools: array of BetaManagedAgentsWebFetchURLSourceToolReference`

                  The tools whose results contribute. Between 1 and 128 entries, each with a unique name. An empty list is rejected; use `none` to allow no tool's results.

                  - `type: "tool_reference"`

                    Must be `tool_reference`.

                  - `name: string`

                    Name of the tool. Matching is exact and case-sensitive.

                    minLength: 1, maxLength: 128

              - `BetaManagedAgentsWebFetchURLSourceExcept object`

                Every tool's results contribute URLs that may be fetched, except the named tools' results.

                - `type: "except"`

                - `tools: array of BetaManagedAgentsWebFetchURLSourceToolReference`

                  The tools whose results do not contribute. Between 1 and 128 entries, each with a unique name. An empty list is rejected; use `all` to include every tool's results.

                  - `type: "tool_reference"`

                    Must be `tool_reference`.

                  - `name: string`

                    Name of the tool. Matching is exact and case-sensitive.

                    minLength: 1, maxLength: 128

            - `server_tool_results: BetaManagedAgentsWebFetchURLSourceToolFilter or null`

              Which of the `web_search` and `web_fetch` tools' results contribute URLs that may be fetched. Null when not set, which allows both.

            - `user_input: BetaManagedAgentsWebFetchURLSourceUserInput or null`

              Whether URLs in the text of user messages may be fetched. Null when not set, which allows them.

              - `BetaManagedAgentsWebFetchURLSourceAll object`

                Every URL from this source may be fetched. This is the default.

              - `BetaManagedAgentsWebFetchURLSourceNone object`

                This source contributes no URLs that may be fetched.

          - `allowed_domains: optional array of string`

          - `blocked_domains: optional array of string`

          - `max_content_tokens: optional number or null`

            format: int32

        - `BetaManagedAgentsWebSearchToolConfig object`

          Configuration for the `web_search` tool.

          - `type: "web_search"`

          - `enabled: boolean`

          - `name: "web_search"`

          - `permission_policy: BetaManagedAgentsAlwaysAllowPolicy or BetaManagedAgentsAlwaysAskPolicy or BetaManagedAgentsAutoPolicy`

            Permission policy for tool execution.

            - `BetaManagedAgentsAlwaysAllowPolicy object`

              Tool calls are automatically approved without user confirmation.

            - `BetaManagedAgentsAlwaysAskPolicy object`

              Tool calls require user confirmation before execution.

            - `BetaManagedAgentsAutoPolicy object`

              The server decides each tool call individually, based on the tool, its input, and the session content so far. A call judged safe evaluates to allow; a call judged high-risk evaluates to deny. A call the server cannot judge evaluates to ask or, for some causes, to deny (for example, when the organization is out of credits or has reached a spend limit).

          - `allowed_domains: optional array of string`

          - `blocked_domains: optional array of string`

          - `user_location: optional BetaManagedAgentsUserLocation or null`

            Approximate user location for search result localization.

            - `type: "approximate"`

              Location precision. Only `approximate` is supported.

            - `city: optional string or null`

              City name.

              minLength: 1, maxLength: 255

            - `country: optional string or null`

              Two-letter ISO 3166-1 country code, uppercase.

              pattern: `^[A-Z]{2}$`

            - `region: optional string or null`

              Region or state name.

              minLength: 1, maxLength: 255

            - `timezone: optional string or null`

              IANA timezone identifier, e.g. `America/Los_Angeles`.

              minLength: 1, maxLength: 255

      - `default_config: BetaManagedAgentsAgentToolsetDefaultConfig`

        Resolved default configuration for agent tools.

        - `enabled: boolean`

        - `permission_policy: BetaManagedAgentsAlwaysAllowPolicy or BetaManagedAgentsAlwaysAskPolicy or BetaManagedAgentsAutoPolicy`

          Permission policy for tool execution.

          - `BetaManagedAgentsAlwaysAllowPolicy object`

            Tool calls are automatically approved without user confirmation.

          - `BetaManagedAgentsAlwaysAskPolicy object`

            Tool calls require user confirmation before execution.

          - `BetaManagedAgentsAutoPolicy object`

            The server decides each tool call individually, based on the tool, its input, and the session content so far. A call judged safe evaluates to allow; a call judged high-risk evaluates to deny. A call the server cannot judge evaluates to ask or, for some causes, to deny (for example, when the organization is out of credits or has reached a spend limit).

    - `BetaManagedAgentsMCPToolset object`

      - `type: "mcp_toolset"`

      - `configs: array of BetaManagedAgentsMCPToolConfig`

        - `enabled: boolean`

        - `name: string`

        - `permission_policy: BetaManagedAgentsAlwaysAllowPolicy or BetaManagedAgentsAlwaysAskPolicy or BetaManagedAgentsAutoPolicy`

          Permission policy for tool execution.

          - `BetaManagedAgentsAlwaysAllowPolicy object`

            Tool calls are automatically approved without user confirmation.

          - `BetaManagedAgentsAlwaysAskPolicy object`

            Tool calls require user confirmation before execution.

          - `BetaManagedAgentsAutoPolicy object`

            The server decides each tool call individually, based on the tool, its input, and the session content so far. A call judged safe evaluates to allow; a call judged high-risk evaluates to deny. A call the server cannot judge evaluates to ask or, for some causes, to deny (for example, when the organization is out of credits or has reached a spend limit).

      - `default_config: BetaManagedAgentsMCPToolsetDefaultConfig`

        Resolved default configuration for all tools from an MCP server.

        - `enabled: boolean`

        - `permission_policy: BetaManagedAgentsAlwaysAllowPolicy or BetaManagedAgentsAlwaysAskPolicy or BetaManagedAgentsAutoPolicy`

          Permission policy for tool execution.

          - `BetaManagedAgentsAlwaysAllowPolicy object`

            Tool calls are automatically approved without user confirmation.

          - `BetaManagedAgentsAlwaysAskPolicy object`

            Tool calls require user confirmation before execution.

          - `BetaManagedAgentsAutoPolicy object`

            The server decides each tool call individually, based on the tool, its input, and the session content so far. A call judged safe evaluates to allow; a call judged high-risk evaluates to deny. A call the server cannot judge evaluates to ask or, for some causes, to deny (for example, when the organization is out of credits or has reached a spend limit).

      - `mcp_server_name: string`

    - `BetaManagedAgentsCustomTool object`

      A custom tool as returned in API responses.

      - `type: "custom"`

      - `description: string`

      - `input_schema: BetaManagedAgentsCustomToolInputSchema`

        JSON Schema for custom tool input parameters.

        - `type: "object"`

        - `properties: optional map[unknown] or null`

        - `required: optional array of string or null`

      - `name: string`

      - `permission_policy: optional BetaManagedAgentsAlwaysAllowPolicy or BetaManagedAgentsAlwaysAskPolicy or BetaManagedAgentsAutoPolicy`

        Permission policy for this tool. May be absent when none was set, which is equivalent to `always_allow`.

        - `BetaManagedAgentsAlwaysAllowPolicy object`

          Tool calls are automatically approved without user confirmation.

        - `BetaManagedAgentsAlwaysAskPolicy object`

          Tool calls require user confirmation before execution.

        - `BetaManagedAgentsAutoPolicy object`

          The server decides each tool call individually, based on the tool, its input, and the session content so far. A call judged safe evaluates to allow; a call judged high-risk evaluates to deny. A call the server cannot judge evaluates to ask or, for some causes, to deny (for example, when the organization is out of credits or has reached a spend limit).

  - `updated_at: string`

    When the agent was last updated, as an RFC 3339 timestamp.

    format: date-time

  - `version: number`

    The agent's current version. Starts at 1 and increments when the agent is modified.

    format: int32
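
Two of the unions above encode decision rules: the `url_sources` tool filter and `permission_policy`. The sketch below restates those rules as described, not as the server implements them. The function names, the tool names, the `absent` marker, and the judgement labels (`safe`, `high_risk`, `undecided`, `undecided_spend`) are hypothetical.

```bash
# Hypothetical: do a tool's results contribute fetchable URLs?
# Usage: tool_contributes <filter type, or null> <tool> [listed tools...]
tool_contributes() {
  local filter_type="$1" tool="$2"
  shift 2
  local listed=no name
  for name in "$@"; do
    # Names are compared exactly, so the match is case-sensitive.
    if [ "$name" = "$tool" ]; then listed=yes; fi
  done
  case "$filter_type" in
    null | all) echo yes ;; # an unset filter allows every tool's results
    none) echo no ;;
    only) echo "$listed" ;;
    except) if [ "$listed" = yes ]; then echo no; else echo yes; fi ;;
    *) return 1 ;;
  esac
}

# Hypothetical: outcome of a tool call under a permission policy.
# Usage: call_outcome <policy type, or absent> [judgement label for auto]
call_outcome() {
  case "$1" in
    always_allow | absent) echo allow ;; # absent applies to custom tools
    always_ask) echo ask ;;
    auto)
      case "${2:-undecided}" in # labels below are assumptions
        safe) echo allow ;;
        high_risk) echo deny ;;
        undecided_spend) echo deny ;; # e.g. out of credits or spend limit
        *) echo ask ;;
      esac
      ;;
    *) return 1 ;;
  esac
}

tool_contributes only lookup_order lookup_order   # prints yes
tool_contributes only Lookup_Order lookup_order   # prints no
tool_contributes except lookup_order lookup_order # prints no
call_outcome auto high_risk                       # prints deny
```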

## Example

```bash
# Requires AGENT_ID and ANTHROPIC_API_KEY. The request has no body.
curl "https://api.anthropic.com/v1/agents/$AGENT_ID/archive" \
    -X POST \
    -H 'Content-Length: 0' \
    -H 'anthropic-version: 2026-10-21' \
    -H 'anthropic-beta: managed-agents-2026-04-01' \
    -H "Authorization: Bearer $ANTHROPIC_API_KEY"
```
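
By default, curl exits with status 0 even when the server returns an HTTP error. A minimal sketch of the same request for use in scripts, which counts any status other than the documented 200 as a failure; `archive_agent` is a hypothetical name.

```bash
# Hypothetical wrapper: prints the response body on HTTP 200, fails otherwise.
archive_agent() {
  local agent_id="$1" body http_code
  body="$(mktemp)"

  # -o saves the body to a file; -w prints only the status code to stdout.
  http_code="$(curl -sS -o "$body" -w '%{http_code}' \
    "https://api.anthropic.com/v1/agents/$agent_id/archive" \
    -X POST \
    -H 'Content-Length: 0' \
    -H 'anthropic-version: 2026-10-21' \
    -H 'anthropic-beta: managed-agents-2026-04-01' \
    -H "Authorization: Bearer $ANTHROPIC_API_KEY")" || {
    rm -f "$body" # transport-level failure (DNS, TLS, connection)
    return 1
  }

  # This wrapper accepts only the documented 200 response.
  if [ "$http_code" != "200" ]; then
    echo "archive failed with HTTP $http_code" >&2
    cat "$body" >&2
    rm -f "$body"
    return 1
  fi

  cat "$body"
  rm -f "$body"
}
```

Call it as `archive_agent "$AGENT_ID" > agent.json`; error bodies go to stderr, so the output file only ever holds a successful response.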

### Response (200)

```json
{
  "id": "agent_011CZkYpogX7uDKUyvBTophP",
  "archived_at": null,
  "created_at": "2026-03-15T10:00:00Z",
  "description": "A general-purpose starter agent.",
  "execution_identity": {
    "type": "service_account"
  },
  "mcp_servers": [
    {
      "name": "example-mcp",
      "type": "url",
      "url": "https://example-server.modelcontextprotocol.io/sse"
    }
  ],
  "metadata": {
    "foo": "bar"
  },
  "model": {
    "id": "claude-opus-5-5",
    "effort": {
      "type": "low"
    },
    "inference_geo": "inference_geo",
    "speed": "standard"
  },
  "multiagent": null,
  "name": "My First Agent",
  "skills": [
    {
      "skill_id": "xlsx",
      "type": "anthropic",
      "version": "1"
    },
    {
      "skill_id": "skill_011CZkZFNu9hAbo3jZPRgTmx",
      "type": "custom",
      "version": "2"
    }
  ],
  "system": "You are a general-purpose agent that can research, write code, run commands, and use connected tools to complete the user's task end to end.",
  "tools": [
    {
      "configs": [],
      "default_config": {
        "enabled": true,
        "permission_policy": {
          "type": "always_ask"
        }
      },
      "type": "agent_toolset_20260401"
    }
  ],
  "type": "agent",
  "updated_at": "2026-03-15T10:00:00Z",
  "version": 1
}
```
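
Because `archived_at` is null when an agent is not archived, a script can inspect it to confirm the state. A minimal dependency-free sketch, assuming the response contains no other key named `archived_at` (for example, inside `metadata`); `archive_state` and the sample timestamp are hypothetical.

```bash
# Hypothetical helper: reads an agent JSON object on stdin.
archive_state() {
  # A string value (opening quote after the colon) means a timestamp is set.
  # Assumption: "archived_at" appears only as the top-level field.
  if grep -Eq '"archived_at"[[:space:]]*:[[:space:]]*"'; then
    echo "archived"
  else
    echo "not archived"
  fi
}

echo '{"archived_at": null}' | archive_state                   # prints not archived
echo '{"archived_at": "2026-03-16T09:00:00Z"}' | archive_state # prints archived
```

If `jq` is available, `jq -e '.archived_at != null'` performs the same check with a real JSON parser and avoids the nested-key caveat.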

## Example (Claude Platform on AWS)

```bash
# Signs the request with AWS Signature Version 4 using the AWS_* credentials.
curl "https://aws-external-anthropic.$AWS_REGION.api.aws/v1/agents/$AGENT_ID/archive" \
    -X POST \
    -H 'anthropic-version: 2026-10-21' \
    -H 'anthropic-beta: managed-agents-2026-04-01' \
    --aws-sigv4 "aws:amz:$AWS_REGION:aws-external-anthropic" \
    --user "$AWS_ACCESS_KEY_ID:$AWS_SECRET_ACCESS_KEY" \
    -H "x-amz-security-token: $AWS_SESSION_TOKEN" \
    -H "anthropic-workspace-id: $ANTHROPIC_AWS_WORKSPACE_ID"
```
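
The `--aws-sigv4` value has the form `provider1:provider2:region:service`, and a session token exists only for temporary AWS credentials. A minimal sketch that adds the token header only when one is set, assuming this endpoint also accepts long-term access keys; `set_aws_auth_args` and `AWS_AUTH_ARGS` are hypothetical names.

```bash
# Hypothetical helper: fills AWS_AUTH_ARGS with curl authentication options.
set_aws_auth_args() {
  AWS_AUTH_ARGS=(
    --aws-sigv4 "aws:amz:${AWS_REGION}:aws-external-anthropic"
    --user "${AWS_ACCESS_KEY_ID}:${AWS_SECRET_ACCESS_KEY}"
  )
  # Assumption: long-term keys work without the session token header.
  if [ -n "${AWS_SESSION_TOKEN:-}" ]; then
    AWS_AUTH_ARGS+=(-H "x-amz-security-token: ${AWS_SESSION_TOKEN}")
  fi
}
```

After calling `set_aws_auth_args`, pass `"${AWS_AUTH_ARGS[@]}"` to curl in place of the three authentication options. `--aws-sigv4` requires curl 7.75.0 or later.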

## Example (Google Cloud, Anthropic managed)

```bash
# Authenticates with an access token from Application Default Credentials.
curl "https://claude.googleapis.com/v1/projects/$ANTHROPIC_GOOGLE_CLOUD_PROJECT/locations/global/workspaces/$ANTHROPIC_GOOGLE_CLOUD_WORKSPACE_ID/invoke/v1/agents/$AGENT_ID/archive" \
    -X POST \
    -H 'Content-Length: 0' \
    -H 'anthropic-version: 2026-10-21' \
    -H 'anthropic-beta: managed-agents-2026-04-01' \
    -H "Authorization: Bearer $(gcloud auth application-default print-access-token)"
```
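
All three platform examples end in the same `/v1/agents/{agent_id}/archive` path and differ in base URL and authentication. A minimal sketch that selects the URL by platform, using the base URLs from those examples; `archive_endpoint` and the labels `anthropic`, `aws`, and `gcp` are hypothetical.

```bash
# Hypothetical helper: prints the full archive URL for a platform label.
archive_endpoint() {
  local platform="$1" agent_id="$2" base
  case "$platform" in # labels are assumptions, not API values
    anthropic)
      base="https://api.anthropic.com"
      ;;
    aws)
      base="https://aws-external-anthropic.${AWS_REGION}.api.aws"
      ;;
    gcp)
      # The project and Workspace are part of the path on Google Cloud.
      base="https://claude.googleapis.com/v1/projects/${ANTHROPIC_GOOGLE_CLOUD_PROJECT}"
      base="${base}/locations/global/workspaces/${ANTHROPIC_GOOGLE_CLOUD_WORKSPACE_ID}/invoke"
      ;;
    *)
      echo "unknown platform: $platform" >&2
      return 1
      ;;
  esac
  printf '%s/v1/agents/%s/archive\n' "$base" "$agent_id"
}
```

Authentication options still have to match the chosen platform.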