---
title: Archive Deployment
url: https://platform.claude.com/docs/en/api/beta/deployments/archive
---

# Archive Deployment

**POST** `/v1/deployments/{deployment_id}/archive`

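Archives a deployment and returns the deployment object. Once archived, the deployment has `archived_at` set and lists no upcoming scheduled runs.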

## Path parameters

- `deployment_id: string`

  Unique identifier of the deployment to archive.

## Headers

- `"anthropic-version": optional string`

  The version of the Claude API you want to use.

  For details, see [versioning and version history](https://platform.claude.com/docs/en/api/versioning?sdk=http).

- `"anthropic-beta": optional array of AnthropicBeta`

  Although the header is typed as optional, this endpoint is in beta, so requests must include `managed-agents-2026-04-01` in this header.

  - `string`

  - `"computer-use-2024-10-22"`

  - `"computer-use-2025-01-24"`

  - `"output-128k-2025-02-19"`

  - `"mcp-client-2025-04-04"`

  - `"mcp-client-2025-11-20"`

  - `"dev-full-thinking-2025-05-14"`

  - `"interleaved-thinking-2025-05-14"`

  - `"code-execution-2025-05-22"`

  - `"context-1m-2025-08-07"`

  - `"context-management-2025-06-27"`

  - `"model-context-window-exceeded-2025-08-26"`

  - `"fast-mode-2026-02-01"`

  - `"output-300k-2026-03-24"`

  - `"user-profiles-2026-03-24"`

  - `"user-profiles-2026-08-18"`

  - `"user-profiles-2026-09-04"`

  - `"advisor-tool-2026-03-01"`

  - `"managed-agents-2026-04-01"`

  - `"dreaming-2026-04-21"`

  - `"thinking-token-count-2026-05-13"`

  - `"server-side-fallback-2026-06-01"`

  - `"server-side-fallback-2026-07-01"`

  - `"fallback-credit-2026-06-01"`

  - `"fallback-credit-2026-07-01"`

  - `"agent-memory-2026-07-22"`

  - `"mid-conversation-tool-changes-2026-07-01"`

  - `"compact-2026-01-12"`

  - `"computer-use-2025-11-24"`

  - `"mcp-tunnels-2026-06-22"`

  - `"structured-outputs-2025-11-13"`

  - `"task-budgets-2026-03-13"`

  - `"thinking-display-updates-2026-08-18"`

  - `"mid-conversation-output-config-2026-07-01"`

  - `"thinking-binding-controls-2026-08-01"`

  - `"mid-conversation-system-clear-at-2026-08-21"`

  - `"compact-2026-09-04"`

  - `"inline-tools-2026-09-15"`

  - `"mcp-client-2026-09-15"`

  - `"ce-plugins-2026-09-01"`

  - `"spend-limit-reads-2026-09-26"`

  - `"telemetry-destinations-2026-08-11"`

  - `"webhooks-2026-10-07"`

  - `"admin-user-sign-out-2026-10-08"`

  - `"message-threads-2026-08-12"`

  - `"analytics-usage-cost-2026-08-24"`

  - `"experimental-claude-tag-2026-10-21"`

  - `"admin-ip-allowlist-2026-10-22"`

  - `"ce-claude-code-managed-settings-2026-10-06"`

  - `"ce-connectors-2026-09-16"`

  - `"ce-project-tags-2026-10-09"`

  - `"efs-2026-10-01"`

  - `"google-managed-data-controls-2026-09-01"`

  - `"mcp-client-2026-11-21"`

  - `"platform-efs-attestation-2026-11-05"`

  - `"resumption-2026-10-08"`

  - `"thinking-display-titles-2026-12-01"`

  - `"user-profiles-billing-2026-10-01"`

- `"anthropic-workspace-id": optional string`

  Optional header to select the Workspace for this request. The value is a Workspace ID (for example, `wrkspc_011CZkZaBF1tNoB5wlCeusgy`).

  Only needed for credentials that can act on more than one Workspace. A credential that belongs to a specific Workspace may omit it; if sent, it must match that Workspace.
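
The header rules above can be collected in one place. The following is a minimal sketch, assuming the Workspace ID (when one is needed) lives in a hypothetical `ANTHROPIC_WORKSPACE_ID` variable. `build_headers` and `HEADER_ARGS` are illustrative names, and the version value is the one used in this page's request examples.

```bash
#!/usr/bin/env bash

# Hypothetical helper: fills the HEADER_ARGS array with curl -H arguments.
build_headers() {
  HEADER_ARGS=(
    -H 'anthropic-version: 2026-10-21'
    -H 'anthropic-beta: managed-agents-2026-04-01'  # required by this beta endpoint
  )
  # Assumption: ANTHROPIC_WORKSPACE_ID is set only when the credential
  # can act on more than one Workspace.
  if [[ -n "${ANTHROPIC_WORKSPACE_ID:-}" ]]; then
    HEADER_ARGS+=(-H "anthropic-workspace-id: $ANTHROPIC_WORKSPACE_ID")
  fi
}

build_headers
# Print each argument on its own line.
printf '%s\n' "${HEADER_ARGS[@]}"
```

Passing `"${HEADER_ARGS[@]}"` to `curl` keeps each header intact as a single argument. Authentication headers are added separately because they differ by platform.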

## Returns

- `BetaManagedAgentsDeployment object`

  A deployment is a configured instance of an agent. It binds the agent to everything needed to run it autonomously: an environment, credentials, initial events, and an optional schedule.

  - `type: "deployment"`

  - `id: string`

    Unique identifier for this deployment.

  - `agent: BetaManagedAgentsAgentReference`

    Reference to the agent this deployment runs, resolved to a concrete version.

    - `type: "agent"`

    - `id: string`

    - `version: number`

      format: int32

  - `archived_at: string or null`

    Time the deployment was archived. Null if not archived.

    format: date-time

  - `async_tools: BetaManagedAgentsSessionAsyncTools`

    Whether the agent can keep working and respond to messages while its tool calls run. Applies to each session created from this deployment.

    - `BetaManagedAgentsSessionAsyncToolsEnabled object`

      The agent can keep working while its tool calls run.

      - `type: "enabled"`

    - `BetaManagedAgentsSessionAsyncToolsDisabled object`

      The agent waits for the results of its tool calls before resuming work.

      - `type: "disabled"`

  - `created_at: string`

    Time the deployment was created.

    format: date-time

  - `description: string or null`

    Description of what the deployment does.

  - `environment_id: string`

    ID of the `environment` where sessions run.

  - `initial_events: array of BetaManagedAgentsDeploymentInitialEvent`

    Events sent to each session immediately after creation.

    - `BetaManagedAgentsDeploymentUserMessageEvent object`

      A user message sent to the session.

      - `type: "user.message"`

      - `content: array of BetaManagedAgentsTextBlock or BetaManagedAgentsImageBlock or BetaManagedAgentsDocumentBlock or BetaManagedAgentsRedactedBlock`

        Array of content blocks for the user message.

        - `BetaManagedAgentsTextBlock object`

          Regular text content.

          - `type: "text"`

          - `text: string`

            The text content.

            minLength: 1

        - `BetaManagedAgentsImageBlock object`

          Image content, provided directly as base64 data or referenced by URL or file ID.

          - `type: "image"`

          - `source: BetaManagedAgentsBase64ImageSource or BetaManagedAgentsURLImageSource or BetaManagedAgentsFileImageSource`

            The source of the image data.

            - `BetaManagedAgentsBase64ImageSource object`

              Base64-encoded image data.

              - `type: "base64"`

              - `data: string`

                Base64-encoded image data.

                minLength: 1

              - `media_type: string`

                MIME type of the image (e.g., "image/png", "image/jpeg", "image/gif", "image/webp").

                minLength: 1

            - `BetaManagedAgentsURLImageSource object`

              Image referenced by URL.

              - `type: "url"`

              - `url: string`

                URL of the image to fetch.

                minLength: 1

            - `BetaManagedAgentsFileImageSource object`

              Image referenced by file ID.

              - `type: "file"`

              - `file_id: string`

                ID of a previously uploaded file.

                minLength: 1

        - `BetaManagedAgentsDocumentBlock object`

          Document content, provided directly as base64 data or plain text, or referenced by URL or file ID.

          - `type: "document"`

          - `source: BetaManagedAgentsBase64DocumentSource or BetaManagedAgentsPlainTextDocumentSource or BetaManagedAgentsURLDocumentSource or BetaManagedAgentsFileDocumentSource`

            The source of the document data.

            - `BetaManagedAgentsBase64DocumentSource object`

              Base64-encoded document data.

              - `type: "base64"`

              - `data: string`

                Base64-encoded document data.

                minLength: 1

              - `media_type: string`

                MIME type of the document (e.g., "application/pdf").

                minLength: 1

            - `BetaManagedAgentsPlainTextDocumentSource object`

              Plain text document content.

              - `type: "text"`

              - `data: string`

                The plain text content.

                minLength: 1

              - `media_type: "text/plain"`

                MIME type of the text content. Must be "text/plain".

            - `BetaManagedAgentsURLDocumentSource object`

              Document referenced by URL.

              - `type: "url"`

              - `url: string`

                URL of the document to fetch.

                minLength: 1

            - `BetaManagedAgentsFileDocumentSource object`

              Document referenced by file ID.

              - `type: "file"`

              - `file_id: string`

                ID of a previously uploaded file.

                minLength: 1

          - `context: optional string or null`

            Additional context about the document for the model.

          - `title: optional string or null`

            The title of the document.

        - `BetaManagedAgentsRedactedBlock object`

          Placeholder for content withheld by Anthropic model policy.

          - `type: "redacted"`

    - `BetaManagedAgentsDeploymentUserDefineOutcomeEvent object`

      An outcome the agent should work toward. The agent begins work on receipt.

      - `type: "user.define_outcome"`

      - `description: string`

        What the agent should produce. This is the task specification.

      - `rubric: BetaManagedAgentsFileRubric or BetaManagedAgentsTextRubric`

        How to grade the outcome, given as inline text or as a file reference.

        - `BetaManagedAgentsFileRubric object`

          Rubric referenced by a file uploaded via the Files API.

          - `type: "file"`

          - `file_id: string`

            ID of the rubric file.

        - `BetaManagedAgentsTextRubric object`

          Rubric content provided inline as text.

          - `type: "text"`

          - `content: string`

            Rubric content in plain text or Markdown. The grader treats it as freeform text.

      - `max_iterations: optional number or null`

        Maximum number of evaluation and revision cycles before giving up. Defaults to 3; maximum 20.

        format: int32

    - `BetaManagedAgentsDeploymentSystemMessageEvent object`

      Privileged context for the accompanying turn and all subsequent turns, appended to the session's system context as a `role: "system"` turn rather than replacing the top-level system prompt.

      - `type: "system.message"`

      - `content: array of BetaManagedAgentsSystemContentBlock`

        System content blocks to append. Text-only.

        - `type: "text"`

        - `text: string`

          The text content.

          minLength: 1

  - `metadata: map[string]`

    Arbitrary key-value metadata. Maximum 16 pairs.

  - `name: string`

    Human-readable name.

  - `paused_reason: BetaManagedAgentsDeploymentPausedReason or null`

    Why the deployment is `paused`. Non-null exactly when `status` is `paused`; null otherwise.

    - `BetaManagedAgentsManualDeploymentPausedReason object`

      The caller invoked the pause endpoint on the deployment.

      - `type: "manual"`

    - `BetaManagedAgentsErrorDeploymentPausedReason object`

      A scheduled run failed with an error that automatically pauses the deployment.

      - `type: "error"`

      - `error: BetaManagedAgentsDeploymentPausedReasonErrorObject`

        The failed run's error.

        - `BetaManagedAgentsEnvironmentArchivedDeploymentPausedReasonErrorObject object`

          The deployment's environment was archived.

          - `type: "environment_archived_error"`

        - `BetaManagedAgentsAgentArchivedDeploymentPausedReasonErrorObject object`

          The deployment's agent was archived.

          - `type: "agent_archived_error"`

        - `BetaManagedAgentsEnvironmentNotFoundDeploymentPausedReasonErrorObject object`

          The deployment's environment no longer exists.

          - `type: "environment_not_found_error"`

        - `BetaManagedAgentsVaultNotFoundDeploymentPausedReasonErrorObject object`

          A vault referenced by the deployment no longer exists.

          - `type: "vault_not_found_error"`

        - `BetaManagedAgentsFileNotFoundDeploymentPausedReasonErrorObject object`

          A file resource referenced by the deployment no longer exists.

          - `type: "file_not_found_error"`

        - `BetaManagedAgentsSessionResourceNotFoundDeploymentPausedReasonErrorObject object`

          A referenced resource no longer exists and its kind was not reported.

          - `type: "session_resource_not_found_error"`

        - `BetaManagedAgentsWorkspaceArchivedDeploymentPausedReasonErrorObject object`

          The deployment's workspace was archived.

          - `type: "workspace_archived_error"`

        - `BetaManagedAgentsOrganizationDisabledDeploymentPausedReasonErrorObject object`

          The deployment's organization is disabled.

          - `type: "organization_disabled_error"`

        - `BetaManagedAgentsMemoryStoreArchivedDeploymentPausedReasonErrorObject object`

          A memory store referenced by the deployment is archived.

          - `type: "memory_store_archived_error"`

        - `BetaManagedAgentsSkillNotFoundDeploymentPausedReasonErrorObject object`

          A skill referenced by the deployment's agent no longer exists.

          - `type: "skill_not_found_error"`

        - `BetaManagedAgentsVaultArchivedDeploymentPausedReasonErrorObject object`

          A vault referenced by the deployment is archived.

          - `type: "vault_archived_error"`

        - `BetaManagedAgentsUnknownDeploymentPausedReasonErrorObject object`

          An unrecognized error auto-paused the deployment. A fallback variant; matches a run whose `error.type` is `unknown_error`.

          - `type: "unknown_error"`

        - `BetaManagedAgentsSelfHostedResourcesUnsupportedDeploymentPausedReasonErrorObject object`

          The deployment configures resources, but its environment is self-hosted and cannot mount them.

          - `type: "self_hosted_resources_unsupported_error"`

        - `BetaManagedAgentsMCPEgressBlockedDeploymentPausedReasonErrorObject object`

          An MCP server host used by the deployment's agent is blocked by the environment's network policy.

          - `type: "mcp_egress_blocked_error"`

  - `resources: array of BetaManagedAgentsSessionResourceConfig`

    Resources attached to sessions created from this deployment. Returned as they were submitted, with write-only credentials omitted.

    - `BetaManagedAgentsGitHubRepositoryResourceConfig object`

      A GitHub repository mounted into each session's container. The authorization token is write-only and never returned.

      - `type: "github_repository"`

      - `url: string`

        GitHub URL of the repository.

      - `checkout: optional BetaManagedAgentsBranchCheckout or BetaManagedAgentsCommitCheckout or null`

        Branch or commit to check out. Defaults to the repository's default branch.

        - `BetaManagedAgentsBranchCheckout object`

          - `type: "branch"`

          - `name: string`

            Branch name to check out.

            minLength: 1, maxLength: 255

        - `BetaManagedAgentsCommitCheckout object`

          - `type: "commit"`

          - `sha: string`

            Full commit SHA to check out.

            minLength: 7, maxLength: 64, pattern: `^[0-9a-fA-F]+$`

      - `mount_path: optional string or null`

        Mount path in the container. Defaults to `/workspace/<repo-name>`.

    - `BetaManagedAgentsFileResourceConfig object`

      A file mounted into each session's container.

      - `type: "file"`

      - `file_id: string`

        ID of a previously uploaded file.

      - `mount_path: optional string or null`

        Mount path in the container. Defaults to `/mnt/session/uploads/<file_id>`.

    - `BetaManagedAgentsMemoryStoreResourceConfig object`

      A memory store attached to each session created from this deployment.

      - `type: "memory_store"`

      - `memory_store_id: string`

        The memory store ID (`memstore_...`). Must belong to the caller's organization and workspace.

      - `access: optional "read_write" or "read_only" or null`

        Access mode for the mounted store. Defaults to `read_write`. `read_only` mounts the store as a read-only filesystem.

        - `"read_write"`

        - `"read_only"`

      - `instructions: optional string or null`

        Per-attachment guidance for the agent on how to use this store. Rendered into the memory section of the system prompt. Maximum 4096 characters.

  - `schedule: BetaManagedAgentsSchedule or null`

    Recurring cron schedule. When present, the deployment runs on this schedule; null means it runs only when triggered manually. The cron variant includes computed timestamps for the upcoming runs and the last run.

    - `type: "cron"`

    - `expression: string`

      5-field POSIX cron expression: minute, hour, day-of-month, month, day-of-week (e.g., `0 9 * * 1-5` for weekdays at 9am). Day-of-week is 0-7, where 0 and 7 both mean Sunday. Extended cron syntax (seconds or year fields, and the special characters `L`, `W`, `#`, and `?`) is not supported, nor are predefined shortcuts such as `@daily`.

      minLength: 1, maxLength: 256

    - `timezone: string`

      IANA timezone identifier (e.g., "America/Los_Angeles", "UTC").

      minLength: 1

    - `last_run_at: optional string or null`

      Time the most recent scheduled run actually started. Null until one completes; preserved after the deployment is archived. Manual runs do not update this.

      format: date-time

    - `upcoming_runs_at: optional array of string`

      Up to 5 timestamps of upcoming cron occurrences. Non-empty for active and paused deployments (for a paused deployment, it reflects what the schedule would do if unpaused); empty once the deployment is archived (`archived_at` set). Each run is offset by a small per-schedule jitter, so it starts at or shortly after its listed time.

  - `status: BetaManagedAgentsDeploymentStatus`

    Computed status of the deployment: `active` or `paused`. Archived deployments report `active` with `archived_at` set.

    - `"active"`

      The deployment is active and can run sessions. Archived deployments also report this status; check `archived_at` to distinguish them.

    - `"paused"`

      The deployment is paused. Autonomous triggers are suppressed; manual runs are still permitted.

  - `updated_at: string`

    Time the deployment was last updated.

    format: date-time

  - `vault_ids: array of string`

    Vault IDs supplying stored credentials for sessions created from this deployment.

  - `budget: optional BetaManagedAgentsBudgetLimit or null`

    Spend ceiling applied to each session created from this deployment. Absent when no budget is set.

    - `type: "limit"`

    - `max_list_cost: BetaMonetaryAmount`

      Maximum list cost the session may accrue. List price is used regardless of any negotiated discount, so the cap is reached when or before the actual charge reaches the same amount.

      - `amount: string`

        Amount in minor units of the currency, as an integer decimal string with no leading zeros: "2500" is $25.00 and "50" is fifty cents. The value is a string rather than a number so that no floating-point rounding is ever applied.

        maxLength: 19, pattern: `^(0|[1-9]\d*)$`

      - `currency: BetaCurrency`

        Uppercase ISO-4217 currency code. `USD` is the only currency currently supported; the accepted set is closed and grows only when a new currency is priced.
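
Two of the fields above carry structured strings that a client may want to display: `budget.max_list_cost.amount` and `schedule.expression`. The following is a minimal sketch, assuming a `USD` amount with two minor-unit digits. `format_usd` and `describe_cron` are hypothetical helpers, not part of the API.

```bash
#!/usr/bin/env bash

# Hypothetical helper: renders a minor-unit amount as dollars (assumes USD).
format_usd() {
  local amount=$1
  local pattern='^(0|[1-9][0-9]{0,18})$'  # no leading zeros, at most 19 digits
  [[ $amount =~ $pattern ]] || return 1
  # Left-pad to three digits so there is always a whole-dollar part.
  while (( ${#amount} < 3 )); do
    amount="0$amount"
  done
  # Split as text: everything except the last two digits, then the last two.
  printf '$%s.%s\n' "${amount%??}" "${amount: -2}"
}

# Hypothetical helper: labels the five cron fields; fails on any other count.
describe_cron() {
  local minute hour dom month dow extra
  read -r minute hour dom month dow extra <<< "$1"
  [[ -n $dow && -z $extra ]] || return 1
  printf 'minute=%s hour=%s day-of-month=%s month=%s day-of-week=%s\n' \
    "$minute" "$hour" "$dom" "$month" "$dow"
}

format_usd 2500              # prints $25.00
format_usd 50                # prints $0.50
describe_cron '0 9 * * 1-5'  # prints minute=0 hour=9 day-of-month=* month=* day-of-week=1-5
```

`format_usd` works on the text instead of using shell arithmetic because a 19-digit amount can exceed a signed 64-bit integer. `describe_cron` checks only the field count, not the contents of each field.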

## Example

```bash
# Requires DEPLOYMENT_ID and ANTHROPIC_API_KEY to be set. The request has no body.
curl "https://api.anthropic.com/v1/deployments/$DEPLOYMENT_ID/archive" \
    -X POST \
    -H 'Content-Length: 0' \
    -H 'anthropic-version: 2026-10-21' \
    -H 'anthropic-beta: managed-agents-2026-04-01' \
    -H "Authorization: Bearer $ANTHROPIC_API_KEY"
```
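
In a script, the same request can be wrapped so that a failed call is not mistaken for success. The following is a minimal sketch, assuming any status other than 200 should be treated as a failure. `archive_deployment` is a hypothetical name.

```bash
#!/usr/bin/env bash

# Hypothetical wrapper: prints the response body on HTTP 200, fails otherwise.
archive_deployment() {
  local id=$1 response status body
  # -w appends a newline and the HTTP status code after the response body.
  response=$(curl -sS -X POST -w '\n%{http_code}' \
    -H 'Content-Length: 0' \
    -H 'anthropic-version: 2026-10-21' \
    -H 'anthropic-beta: managed-agents-2026-04-01' \
    -H "Authorization: Bearer $ANTHROPIC_API_KEY" \
    "https://api.anthropic.com/v1/deployments/$id/archive") || return 1

  status=${response##*$'\n'}  # text after the last newline
  body=${response%$'\n'*}     # text before the last newline

  # Assumption: only 200 counts as success.
  if [[ $status != 200 ]]; then
    printf 'archive failed (HTTP %s): %s\n' "$status" "$body" >&2
    return 1
  fi
  printf '%s\n' "$body"
}

# Usage: archive_deployment "$DEPLOYMENT_ID" > deployment.json
```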

### Response (200)

```json
{
  "id": "depl_011CZkZcDH3vPqd7xnEfwTai",
  "agent": {
    "id": "agent_011CZkYpogX7uDKUyvBTophP",
    "type": "agent",
    "version": 1
  },
  "archived_at": null,
  "async_tools": {
    "type": "disabled"
  },
  "created_at": "2026-03-15T10:00:00Z",
  "description": "Compiles yesterday's orders into a report every weekday morning.",
  "environment_id": "env_011CZkZ9X2dpNyB7HsEFoRfW",
  "initial_events": [
    {
      "content": [
        {
          "text": "Compile yesterday's orders into report.md.",
          "type": "text"
        }
      ],
      "type": "user.message"
    }
  ],
  "metadata": {},
  "name": "Daily order report",
  "paused_reason": null,
  "resources": [],
  "schedule": {
    "expression": "0 9 * * 1-5",
    "timezone": "America/Los_Angeles",
    "type": "cron",
    "last_run_at": "2026-03-16T16:00:09Z",
    "upcoming_runs_at": [
      "2026-03-17T16:00:00Z",
      "2026-03-18T16:00:00Z"
    ]
  },
  "status": "active",
  "type": "deployment",
  "updated_at": "2026-03-15T10:00:00Z",
  "vault_ids": [
    "vlt_011CZkZDLs7fYzm1hXNPeRjv"
  ],
  "budget": {
    "max_list_cost": {
      "amount": "2500",
      "currency": "USD"
    },
    "type": "limit"
  }
}
```
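
Because archived deployments also report `status: "active"`, `status` alone cannot confirm that a deployment is archived. The following is a minimal sketch of checking `archived_at` first. `deployment_state`, its `archived` label, and the `deployment.json` file name are hypothetical, and the usage line assumes `jq` is installed.

```bash
#!/usr/bin/env bash

# Hypothetical helper: combines status and archived_at into one label.
# "archived" is a client-side label, not a status value returned by the API.
deployment_state() {
  local status=$1 archived_at=$2
  # jq -r prints the literal text "null" for a JSON null.
  if [[ -n $archived_at && $archived_at != null ]]; then
    echo archived
  else
    echo "$status"
  fi
}

deployment_state active null                  # prints active
deployment_state paused null                  # prints paused
deployment_state active 2026-03-16T18:00:00Z  # prints archived

# Usage with a saved response (assumes jq):
#   deployment_state "$(jq -r .status deployment.json)" "$(jq -r .archived_at deployment.json)"
```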

## Example (Claude Platform on AWS)

```bash
# Signs the request with AWS Signature Version 4 (--aws-sigv4 requires curl 7.75.0 or later).
curl "https://aws-external-anthropic.$AWS_REGION.api.aws/v1/deployments/$DEPLOYMENT_ID/archive" \
    -X POST \
    -H 'anthropic-version: 2026-10-21' \
    -H 'anthropic-beta: managed-agents-2026-04-01' \
    --aws-sigv4 "aws:amz:$AWS_REGION:aws-external-anthropic" \
    --user "$AWS_ACCESS_KEY_ID:$AWS_SECRET_ACCESS_KEY" \
    -H "x-amz-security-token: $AWS_SESSION_TOKEN" \
    -H "anthropic-workspace-id: $ANTHROPIC_AWS_WORKSPACE_ID"
```
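
AWS issues a session token only with temporary credentials, so a script may need to send `x-amz-security-token` conditionally. The following is a minimal sketch, assuming `AWS_SESSION_TOKEN` is unset when long-term access keys are used. `archive_on_aws` is a hypothetical name.

```bash
#!/usr/bin/env bash

# Hypothetical wrapper around the SigV4-signed archive request.
archive_on_aws() {
  local id=$1
  local args=(
    -X POST
    -H 'anthropic-version: 2026-10-21'
    -H 'anthropic-beta: managed-agents-2026-04-01'
    -H "anthropic-workspace-id: $ANTHROPIC_AWS_WORKSPACE_ID"
    --aws-sigv4 "aws:amz:$AWS_REGION:aws-external-anthropic"
    --user "$AWS_ACCESS_KEY_ID:$AWS_SECRET_ACCESS_KEY"
  )
  # Assumption: the token is present only for temporary credentials.
  if [[ -n "${AWS_SESSION_TOKEN:-}" ]]; then
    args+=(-H "x-amz-security-token: $AWS_SESSION_TOKEN")
  fi
  curl "${args[@]}" \
    "https://aws-external-anthropic.$AWS_REGION.api.aws/v1/deployments/$id/archive"
}

# Usage: archive_on_aws "$DEPLOYMENT_ID"
```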

## Example (Google Cloud, Anthropic managed)

```bash
# Authenticates with an access token from Application Default Credentials.
curl "https://claude.googleapis.com/v1/projects/$ANTHROPIC_GOOGLE_CLOUD_PROJECT/locations/global/workspaces/$ANTHROPIC_GOOGLE_CLOUD_WORKSPACE_ID/invoke/v1/deployments/$DEPLOYMENT_ID/archive" \
    -X POST \
    -H 'Content-Length: 0' \
    -H 'anthropic-version: 2026-10-21' \
    -H 'anthropic-beta: managed-agents-2026-04-01' \
    -H "Authorization: Bearer $(gcloud auth application-default print-access-token)"
```
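
The three request examples share the same endpoint path and differ in base URL and authentication. The following is a minimal sketch that builds the URL for each platform from the variables those examples use. `archive_url` and the platform labels `anthropic`, `aws`, and `gcp` are hypothetical.

```bash
#!/usr/bin/env bash

# Hypothetical helper: prints the archive URL for a platform label and deployment ID.
archive_url() {
  local platform=$1 id=$2 base
  case $platform in
    anthropic)
      base='https://api.anthropic.com' ;;
    aws)
      base="https://aws-external-anthropic.$AWS_REGION.api.aws" ;;
    gcp)
      base="https://claude.googleapis.com/v1/projects/$ANTHROPIC_GOOGLE_CLOUD_PROJECT"
      base+="/locations/global/workspaces/$ANTHROPIC_GOOGLE_CLOUD_WORKSPACE_ID/invoke" ;;
    *)
      printf 'unknown platform: %s\n' "$platform" >&2
      return 1 ;;
  esac
  # The endpoint path is the same on every platform.
  printf '%s/v1/deployments/%s/archive\n' "$base" "$id"
}

archive_url anthropic depl_011CZkZcDH3vPqd7xnEfwTai
# prints https://api.anthropic.com/v1/deployments/depl_011CZkZcDH3vPqd7xnEfwTai/archive
```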