---
title: Archive Environment
url: https://platform.claude.com/docs/en/api/beta/environments/archive
---

# Archive Environment

**POST** `/v1/environments/{environment_id}/archive`

Archive an environment by ID. Archived environments cannot be used to create new sessions.

## Path parameters

- `environment_id: string`

  The ID of the environment to archive (e.g., `env_...`).

## Headers

- `"anthropic-version": optional string`

  The version of the Claude API you want to use.

  Read more about [versioning and our version history](https://platform.claude.com/docs/en/api/versioning?sdk=http).

- `"anthropic-beta": optional array of AnthropicBeta`

  Optional header to specify the beta version(s) you want to use.

  - `string`

  - `"computer-use-2024-10-22"`

  - `"computer-use-2025-01-24"`

  - `"output-128k-2025-02-19"`

  - `"mcp-client-2025-04-04"`

  - `"mcp-client-2025-11-20"`

  - `"dev-full-thinking-2025-05-14"`

  - `"interleaved-thinking-2025-05-14"`

  - `"code-execution-2025-05-22"`

  - `"context-1m-2025-08-07"`

  - `"context-management-2025-06-27"`

  - `"model-context-window-exceeded-2025-08-26"`

  - `"fast-mode-2026-02-01"`

  - `"output-300k-2026-03-24"`

  - `"user-profiles-2026-03-24"`

  - `"user-profiles-2026-08-18"`

  - `"user-profiles-2026-09-04"`

  - `"advisor-tool-2026-03-01"`

  - `"managed-agents-2026-04-01"`

  - `"dreaming-2026-04-21"`

  - `"thinking-token-count-2026-05-13"`

  - `"server-side-fallback-2026-06-01"`

  - `"server-side-fallback-2026-07-01"`

  - `"fallback-credit-2026-06-01"`

  - `"fallback-credit-2026-07-01"`

  - `"agent-memory-2026-07-22"`

  - `"mid-conversation-tool-changes-2026-07-01"`

  - `"compact-2026-01-12"`

  - `"computer-use-2025-11-24"`

  - `"mcp-tunnels-2026-06-22"`

  - `"structured-outputs-2025-11-13"`

  - `"task-budgets-2026-03-13"`

  - `"thinking-display-updates-2026-08-18"`

  - `"mid-conversation-output-config-2026-07-01"`

  - `"thinking-binding-controls-2026-08-01"`

  - `"mid-conversation-system-clear-at-2026-08-21"`

  - `"compact-2026-09-04"`

  - `"inline-tools-2026-09-15"`

  - `"mcp-client-2026-09-15"`

  - `"ce-plugins-2026-09-01"`

  - `"spend-limit-reads-2026-09-26"`

  - `"telemetry-destinations-2026-08-11"`

  - `"webhooks-2026-10-07"`

  - `"admin-user-sign-out-2026-10-08"`

  - `"message-threads-2026-08-12"`

  - `"analytics-usage-cost-2026-08-24"`

  - `"experimental-claude-tag-2026-10-21"`

  - `"admin-ip-allowlist-2026-10-22"`

  - `"ce-claude-code-managed-settings-2026-10-06"`

  - `"ce-connectors-2026-09-16"`

  - `"ce-project-tags-2026-10-09"`

  - `"efs-2026-10-01"`

  - `"google-managed-data-controls-2026-09-01"`

  - `"mcp-client-2026-11-21"`

  - `"platform-efs-attestation-2026-11-05"`

  - `"resumption-2026-10-08"`

  - `"thinking-display-titles-2026-12-01"`

  - `"user-profiles-billing-2026-10-01"`

- `"anthropic-workspace-id": optional string`

  Optional header to select the Workspace for this request. The value is a Workspace ID (for example, `wrkspc_011CZkZaBF1tNoB5wlCeusgy`).

  Only needed for credentials that can act on more than one Workspace. A credential that belongs to a specific Workspace may omit it; if sent, it must match that Workspace.
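
The following is a minimal sketch of how these headers might be assembled, sending `anthropic-workspace-id` only when a Workspace ID is supplied. The `archive_headers` helper is hypothetical, and it joins several beta values with commas in a single header. The version value is the one used in the examples on this page.

```bash
# Hypothetical helper, not part of any SDK or CLI.
# Usage: archive_headers WORKSPACE_ID BETA [BETA...]
# Prints one header per line; pass an empty WORKSPACE_ID to omit that header.
archive_headers() {
  local workspace_id="$1"
  shift

  # Multiple beta values are joined with commas in one header.
  local betas
  betas=$(IFS=,; printf '%s' "$*")

  printf 'anthropic-version: %s\n' '2026-10-21'
  printf 'anthropic-beta: %s\n' "$betas"

  # Only needed for credentials that can act on more than one Workspace.
  if [ -n "$workspace_id" ]; then
    printf 'anthropic-workspace-id: %s\n' "$workspace_id"
  fi
}
```

For example, `archive_headers "" managed-agents-2026-04-01 > headers.txt` writes a file that curl 7.55.0 or later can read with `-H @headers.txt`.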

## Returns

- `BetaEnvironment object`

  Unified Environment resource for both cloud and self-hosted environments.

  - `type: "environment"`

    The type of object (always `environment`).

    default: environment

  - `id: string`

    Environment identifier (e.g., `env_...`).

  - `archived_at: string or null`

    RFC 3339 timestamp of when the environment was archived, or `null` if it is not archived.

  - `config: BetaCloudConfig or BetaSelfHostedConfig`

    Environment configuration (either Anthropic Cloud or self-hosted).

    - `BetaCloudConfig object`

      `cloud` environment configuration.

      - `type: "cloud"`

        Environment type (always `cloud`).

      - `networking: BetaUnrestrictedNetwork or BetaLimitedNetwork`

        Network configuration policy.

        - `BetaUnrestrictedNetwork object`

          Unrestricted network access.

          - `type: "unrestricted"`

            Network policy type (always `unrestricted`).

        - `BetaLimitedNetwork object`

          Limited network access.

          - `type: "limited"`

            Network policy type (always `limited`).

          - `allow_mcp_servers: boolean`

            Permits outbound access to MCP server endpoints configured on the agent, beyond those listed in the `allowed_hosts` array.

          - `allow_package_managers: boolean`

            Permits outbound access to public package registries (PyPI, npm, etc.) beyond those listed in the `allowed_hosts` array.

          - `allowed_hosts: array of string`

            Specifies domains the container can reach.

      - `packages: BetaPackages`

        Package manager configuration.

        - `type: optional "packages"`

          Package configuration type.

          default: packages

        - `apt: array of string`

          Ubuntu/Debian packages to install.

        - `cargo: array of string`

          Rust packages to install.

        - `gem: array of string`

          Ruby packages to install.

        - `go: array of string`

          Go packages to install.

        - `npm: array of string`

          Node.js packages to install.

        - `pip: array of string`

          Python packages to install.

    - `BetaSelfHostedConfig object`

      Configuration for self-hosted environments.

      - `type: "self_hosted"`

        Environment type (always `self_hosted`).

  - `created_at: string`

    RFC 3339 timestamp of when the environment was created.

  - `description: string or null`

    User-provided description of the environment, or `null` when unset.

  - `metadata: map[string]`

    User-provided metadata key-value pairs.

  - `name: string`

    Human-readable name for the environment.

  - `updated_at: string`

    RFC 3339 timestamp of when the environment was last updated.

  - `scope: optional "organization" or "account"`

    The visibility scope for this environment. `organization` means the environment is visible to all accounts; `account` means it is visible only to the owning account.

    - `"organization"`

    - `"account"`

## Errors

In addition to the codes listed here, any method can return the general [HTTP errors](https://platform.claude.com/docs/en/api/errors?sdk=http).

Each code below is the value of `error.details.error_code` in the response body.

- `claude_code_key_creator_not_member` (HTTP status 400)

  The API key belongs to the Claude Code workspace, and the user who created it is no longer a member of the organization or of that workspace.

- `organization_on_hold` (HTTP status 400)

  Anthropic has disabled the organization for trust and safety reasons. An organization disabled for any other reason, such as billing, does not get this code. `appeal_url`, when present, is where the organization can appeal.
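
Both codes share HTTP status 400, so a client needs `error.details.error_code` to tell them apart. A minimal sketch follows; the `explain_archive_error` helper and its messages are hypothetical, and it assumes the key `error_code` appears at most once in the body.

```bash
# Hypothetical helper: reads an error response body on stdin and prints a hint.
explain_archive_error() {
  local code
  # Assumption: "error_code" appears at most once, so text matching suffices.
  code=$(sed -n 's/.*"error_code"[[:space:]]*:[[:space:]]*"\([^"]*\)".*/\1/p')

  case "$code" in
    claude_code_key_creator_not_member)
      echo "key creator is no longer a member of the organization or workspace" ;;
    organization_on_hold)
      echo "organization is on hold; check appeal_url if present" ;;
    *)
      # No endpoint-specific code: fall back to general HTTP error handling.
      echo "general HTTP error" ;;
  esac
}
```

Text matching keeps the sketch free of dependencies; a JSON parser such as `jq` is more robust in production scripts.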

## Example

```bash
curl "https://api.anthropic.com/v1/environments/$ENVIRONMENT_ID/archive" \
    -X POST \
    -H 'Content-Length: 0' \
    -H 'anthropic-version: 2026-10-21' \
    -H 'anthropic-beta: managed-agents-2026-04-01' \
    -H "Authorization: Bearer $ANTHROPIC_API_KEY"
```

### Response (200)

```json
{
  "id": "env_011CZkZ9X2dpNyB7HsEFoRfW",
  "archived_at": null,
  "config": {
    "networking": {
      "allow_mcp_servers": false,
      "allow_package_managers": true,
      "allowed_hosts": [
        "api.example.com"
      ],
      "type": "limited"
    },
    "packages": {
      "apt": [],
      "cargo": [],
      "gem": [],
      "go": [],
      "npm": [],
      "pip": [
        "pandas",
        "numpy"
      ],
      "type": "packages"
    },
    "type": "cloud"
  },
  "created_at": "2026-03-15T10:00:00Z",
  "description": "Python environment with data-analysis packages.",
  "metadata": {},
  "name": "python-data-analysis",
  "type": "environment",
  "updated_at": "2026-03-15T10:00:00Z",
  "scope": "organization"
}
```
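
Because `archived_at` is a timestamp for archived environments and `null` otherwise, a script can use it to check an environment's state. In this sketch, the `archived_at` and `is_archived` helpers are hypothetical, and it is assumed that no `metadata` key is also named `archived_at`.

```bash
# Hypothetical helper: prints the archived_at timestamp from a BetaEnvironment
# body on stdin, or nothing when the value is null.
# Assumption: no other key in the body (such as metadata) is named archived_at.
archived_at() {
  sed -n 's/.*"archived_at"[[:space:]]*:[[:space:]]*"\([^"]*\)".*/\1/p'
}

# Hypothetical helper: succeeds only when archived_at holds a string value.
is_archived() {
  [ -n "$(archived_at)" ]
}
```

Piping a response body into `is_archived` yields exit status 0 for an archived environment. A body with `"archived_at": null`, like the sample above, yields a nonzero status.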

## Example (Claude Platform on AWS)

```bash
curl "https://aws-external-anthropic.$AWS_REGION.api.aws/v1/environments/$ENVIRONMENT_ID/archive" \
    -X POST \
    -H 'anthropic-version: 2026-10-21' \
    -H 'anthropic-beta: managed-agents-2026-04-01' \
    --aws-sigv4 "aws:amz:$AWS_REGION:aws-external-anthropic" \
    --user "$AWS_ACCESS_KEY_ID:$AWS_SECRET_ACCESS_KEY" \
    -H "x-amz-security-token: $AWS_SESSION_TOKEN" \
    -H "anthropic-workspace-id: $ANTHROPIC_AWS_WORKSPACE_ID"
```

## Example (Google Cloud, Anthropic managed)

```bash
curl "https://claude.googleapis.com/v1/projects/$ANTHROPIC_GOOGLE_CLOUD_PROJECT/locations/global/workspaces/$ANTHROPIC_GOOGLE_CLOUD_WORKSPACE_ID/invoke/v1/environments/$ENVIRONMENT_ID/archive" \
    -X POST \
    -H 'Content-Length: 0' \
    -H 'anthropic-version: 2026-10-21' \
    -H 'anthropic-beta: managed-agents-2026-04-01' \
    -H "Authorization: Bearer $(gcloud auth application-default print-access-token)"
```
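
The three examples share the path `/v1/environments/{environment_id}/archive` and differ in base URL and authentication. The sketch below factors out the URL part, using the base URLs and environment variables from those examples; the `archive_url` helper and the platform labels `anthropic`, `aws`, and `gcp` are hypothetical.

```bash
# Hypothetical helper. Usage: archive_url PLATFORM ENVIRONMENT_ID
# PLATFORM labels (anthropic, aws, gcp) are illustrative, not API values.
archive_url() {
  local platform="$1" environment_id="$2" base

  case "$platform" in
    anthropic)
      base="https://api.anthropic.com" ;;
    aws)
      # ${VAR:?} aborts with an error if the variable is unset or empty.
      base="https://aws-external-anthropic.${AWS_REGION:?}.api.aws" ;;
    gcp)
      base="https://claude.googleapis.com/v1/projects/${ANTHROPIC_GOOGLE_CLOUD_PROJECT:?}"
      base="$base/locations/global/workspaces/${ANTHROPIC_GOOGLE_CLOUD_WORKSPACE_ID:?}/invoke" ;;
    *)
      echo "unknown platform: $platform" >&2
      return 1 ;;
  esac

  # The resource path is identical on every platform.
  printf '%s/v1/environments/%s/archive\n' "$base" "$environment_id"
}
```

The helper only builds the URL. Each request still needs its platform's credentials, which in these examples are an API key for the Claude API, SigV4 signing on AWS, and a `gcloud` access token on Google Cloud.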