---
title: Archive Federation Issuer
url: https://platform.claude.com/docs/en/api/beta/organization/federation/issuers/archive
---

# Archive Federation Issuer

**POST** `/v1/organizations/federation_issuers/{federation_issuer_id}/archive`

**Requires an OAuth access token with the `org:admin` scope**, from `ant auth login --scope org:admin` or a workload identity federation rule; Admin API keys are not accepted. See [Manage WIF with the Admin API](https://platform.claude.com/docs/en/manage-claude/wif-admin-api?sdk=http).

Archive a federation issuer.

This operation is idempotent: re-archiving returns the issuer with its original
`archived_at`. The request is rejected with HTTP 400 if any live (non-archived)
federation rule still references the issuer. A rule's issuer cannot be changed,
so archive those rules first; to keep a rule in use, recreate it against another
issuer and archive the original.
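
A minimal sketch of how a script might branch on these outcomes. The function name `archive_issuer` and the variable `ANTHROPIC_OAUTH_TOKEN` (holding an `org:admin` OAuth access token) are hypothetical, and treating every 400 as a sign of live rules is an assumption, since a 400 could have other causes.

```bash
# Hypothetical helper: archive one issuer and report the outcome by HTTP status.
# Assumes ANTHROPIC_OAUTH_TOKEN (placeholder name) holds an org:admin OAuth token.
archive_issuer() {
  local issuer_id="$1"
  local http_code
  # Discard the body and capture only the status code.
  http_code=$(curl -s -o /dev/null -w '%{http_code}' -X POST \
    "https://api.anthropic.com/v1/organizations/federation_issuers/${issuer_id}/archive" \
    -H 'Content-Length: 0' \
    -H 'anthropic-version: 2026-10-21' \
    -H "Authorization: Bearer ${ANTHROPIC_OAUTH_TOKEN}")

  case "$http_code" in
    200)
      # Covers both a first archive and a repeat call.
      echo "archived"
      ;;
    400)
      # Assumption: live federation rules still reference this issuer.
      echo "rejected: check for live rules referencing ${issuer_id}" >&2
      return 1
      ;;
    *)
      echo "unexpected HTTP status ${http_code}" >&2
      return 2
      ;;
  esac
}

# Usage: archive_issuer "$FEDERATION_ISSUER_ID"
```

Because a repeat call has no further effect, the helper can be retried after a timeout without first checking whether the earlier attempt succeeded.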

## Path parameters

- `federation_issuer_id: string`

  ID of the federation issuer to archive.

## Headers

- `"anthropic-version": optional string`

  The version of the Claude API you want to use.

  Read more about [versioning and the version history](https://platform.claude.com/docs/en/api/versioning?sdk=http).

- `"anthropic-beta": optional array of AnthropicBeta`

  Optional header to specify the beta version(s) you want to use.

  - `string`

  - `"computer-use-2024-10-22"`

  - `"computer-use-2025-01-24"`

  - `"output-128k-2025-02-19"`

  - `"mcp-client-2025-04-04"`

  - `"mcp-client-2025-11-20"`

  - `"dev-full-thinking-2025-05-14"`

  - `"interleaved-thinking-2025-05-14"`

  - `"code-execution-2025-05-22"`

  - `"context-1m-2025-08-07"`

  - `"context-management-2025-06-27"`

  - `"model-context-window-exceeded-2025-08-26"`

  - `"fast-mode-2026-02-01"`

  - `"output-300k-2026-03-24"`

  - `"user-profiles-2026-03-24"`

  - `"user-profiles-2026-08-18"`

  - `"user-profiles-2026-09-04"`

  - `"advisor-tool-2026-03-01"`

  - `"managed-agents-2026-04-01"`

  - `"dreaming-2026-04-21"`

  - `"thinking-token-count-2026-05-13"`

  - `"server-side-fallback-2026-06-01"`

  - `"server-side-fallback-2026-07-01"`

  - `"fallback-credit-2026-06-01"`

  - `"fallback-credit-2026-07-01"`

  - `"agent-memory-2026-07-22"`

  - `"mid-conversation-tool-changes-2026-07-01"`

  - `"compact-2026-01-12"`

  - `"computer-use-2025-11-24"`

  - `"mcp-tunnels-2026-06-22"`

  - `"structured-outputs-2025-11-13"`

  - `"task-budgets-2026-03-13"`

  - `"thinking-display-updates-2026-08-18"`

  - `"mid-conversation-output-config-2026-07-01"`

  - `"thinking-binding-controls-2026-08-01"`

  - `"mid-conversation-system-clear-at-2026-08-21"`

  - `"compact-2026-09-04"`

  - `"inline-tools-2026-09-15"`

  - `"mcp-client-2026-09-15"`

  - `"ce-plugins-2026-09-01"`

  - `"spend-limit-reads-2026-09-26"`

  - `"telemetry-destinations-2026-08-11"`

  - `"webhooks-2026-10-07"`

  - `"admin-user-sign-out-2026-10-08"`

  - `"message-threads-2026-08-12"`

  - `"analytics-usage-cost-2026-08-24"`

  - `"experimental-claude-tag-2026-10-21"`

  - `"admin-ip-allowlist-2026-10-22"`

  - `"ce-claude-code-managed-settings-2026-10-06"`

  - `"ce-connectors-2026-09-16"`

  - `"ce-project-tags-2026-10-09"`

  - `"efs-2026-10-01"`

  - `"google-managed-data-controls-2026-09-01"`

  - `"mcp-client-2026-11-21"`

  - `"platform-efs-attestation-2026-11-05"`

  - `"resumption-2026-10-08"`

  - `"thinking-display-titles-2026-12-01"`

  - `"user-profiles-billing-2026-10-01"`
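
Since `anthropic-beta` takes an array, a raw HTTP request needs to serialize it. A minimal sketch, assuming multiple values are sent as one comma-separated header; `beta_header` is a hypothetical helper, and the two beta names are arbitrary picks from the list, not ones this endpoint requires.

```bash
# Hypothetical helper: join beta names into a single header line.
# Assumption: multiple values are comma-separated in one header.
beta_header() {
  local IFS=','   # "$*" joins the arguments with the first character of IFS
  printf 'anthropic-beta: %s\n' "$*"
}

beta_header "webhooks-2026-10-07" "compact-2026-09-04"
# anthropic-beta: webhooks-2026-10-07,compact-2026-09-04
```

The result can be passed to curl as `-H "$(beta_header "webhooks-2026-10-07")"`.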

## Returns

- `BetaFederationIssuer object`

  Registered external OIDC identity provider.

  Records an external IdP the organization trusts for the RFC 7523
  jwt-bearer grant. The `issuer_url` must match the JWT `iss` claim exactly.

  - `type: "federation_issuer"`

    default: federation_issuer

  - `id: string`

    Tagged ID of the federation issuer.

  - `archived_at: string or null`

    When this issuer was archived. If set, all rules referencing this issuer reject token exchange.

    format: date-time

  - `archived_by_actor_id: string or null`

    Tagged ID (`user_`/`svac_`) of the actor that archived this issuer.

  - `check_jti: boolean`

    Whether the jwt-bearer exchange enforces JTI single-use (replay protection) for tokens from this issuer. Applies only to assertions carrying a `jti` claim; tokens without one are accepted without single-use enforcement.

  - `created_at: string`

    When this issuer was created.

    format: date-time

  - `created_by_actor_id: string or null`

    Tagged ID (`user_`/`svac_`) of the actor that created this issuer.

  - `issuer_url: string`

    The expected `iss` claim value. The `iss` claim of each incoming JWT must match it exactly.

  - `jwks: BetaJWKSDiscovery or BetaJWKSExplicitURL or BetaJWKSInline`

    How signing keys are obtained for signature verification.

    - `BetaJWKSDiscovery object`

      JWKS via the issuer's OIDC discovery document.

      - `type: "discovery"`

      - `ca_cert_pem: optional string or null`

        Optional custom CA (PEM) for TLS verification of the JWKS fetch.

        maxLength: 8192

      - `discovery_base: optional string or null`

        Set when the discovery URL differs from `issuer_url`.

    - `BetaJWKSExplicitURL object`

      JWKS fetched from a fixed endpoint.

      - `type: "explicit_url"`

      - `url: string`

        JWKS endpoint.

        minLength: 1

      - `ca_cert_pem: optional string or null`

        Optional custom CA (PEM) for TLS verification of the JWKS fetch.

        maxLength: 8192

    - `BetaJWKSInline object`

      JWKS supplied directly; no network fetch.

      - `type: "inline"`

      - `keys: array of map[unknown]`

        Inline JWK objects.

        minItems: 1

  - `jwks_polling_disabled_at: string or null`

    If set, Anthropic's JWKS poller has paused polling for this issuer after repeated fetch failures. Re-enable by sending `jwks_polling_disabled: false` via the issuer update endpoint (POST) once the upstream JWKS endpoint is fixed. You may need a Console session for this if the issuer backs a rule with any scope other than `workspace:developer` or `workspace:inference`. See [Permissions and constraints](https://platform.claude.com/docs/en/manage-claude/wif-admin-api?sdk=http#permissions-and-constraints).

    format: date-time

  - `max_jwt_lifetime_seconds: number`

    Maximum allowed iat→exp spread for assertions from this issuer (1-176400 seconds, i.e. up to 49h). Assertions must carry both `iat` and `exp`; a missing `iat` is rejected.

  - `name: string`

    Admin-chosen slug identifier.

  - `poll_status: BetaFederationIssuerPollStatus or null`

    Live state of Anthropic's JWKS polling for this issuer. Populated on both single-issuer retrieval and list responses, including archived issuers. Typically null for inline-key issuers (no polling), or when poll status is temporarily unavailable or polling has not started yet.

    - `consecutive_failures: number`

      Consecutive fetch failures since the last success.

    - `last_fetched_at: string or null`

      When the last successful fetch completed.

      format: date-time

    - `next_poll_at: string or null`

      When the next fetch is scheduled. Null if paused.

      format: date-time

  - `updated_at: string`

    When this issuer was last updated.

    format: date-time

  - `updated_by_actor_id: string or null`

    Tagged ID (`user_`/`svac_`) of the actor that last updated this issuer.
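
Several of these fields (`archived_at`, `issuer_url`, `max_jwt_lifetime_seconds`, `check_jti`) constrain which assertions are accepted at token exchange. The sketch below restates those rules locally; it is not Anthropic's implementation and omits signature verification and expiry checks. The function names, the check order, the inclusive lifetime bound, the file-based `jti` store, and the sample values are all assumptions.

```bash
# Hypothetical check of decoded claims against issuer settings.
# An empty string stands in for null or a missing claim.
# Assumptions: check order, and a lifetime equal to the maximum is allowed.
check_claims() {
  local issuer_url="$1" max_lifetime="$2" archived_at="$3"
  local iss="$4" iat="$5" exp="$6"
  if [ -n "$archived_at" ]; then
    echo "reject: issuer archived"
  elif [ "$iss" != "$issuer_url" ]; then
    echo "reject: iss mismatch"        # exact string comparison
  elif [ -z "$iat" ] || [ -z "$exp" ]; then
    echo "reject: missing iat or exp"
  elif [ $((exp - iat)) -gt "$max_lifetime" ]; then
    echo "reject: lifetime too long"
  else
    echo "accept"
  fi
}

# Hypothetical single-use check; seen_file holds one used jti per line.
check_jti_single_use() {
  local check_jti="$1" jti="$2" seen_file="$3"
  if [ "$check_jti" != "true" ] || [ -z "$jti" ]; then
    echo "accept"                      # enforcement off, or no jti claim
  elif grep -qxF -- "$jti" "$seen_file"; then
    echo "reject: jti replayed"
  else
    printf '%s\n' "$jti" >> "$seen_file"
    echo "accept"
  fi
}

url="https://token.actions.githubusercontent.com"
check_claims "$url" 3600 "" "$url" 1700000000 1700000300    # accept
check_claims "$url" 3600 "" "$url/" 1700000000 1700000300   # reject: iss mismatch
check_claims "$url" 3600 "" "$url" 1700000000 1700007200    # reject: lifetime too long
```

The second call shows why the exact match matters: a trailing slash is enough to make `iss` differ from `issuer_url`.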

## Errors

Any method can also return the general [HTTP errors](https://platform.claude.com/docs/en/api/errors?sdk=http).

Each code below is the value of `error.details.error_code` in the response body.

- `sandbox_egress_restricted` (HTTP status 403)

  The request came from a Claude sandbox with restricted network access, which is not allowed to make this request. Send it from outside the sandbox, or from a sandbox with unrestricted network access.
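
A minimal sketch of reading the code from an error response. `error_code_of` is a hypothetical helper, and the sample body is trimmed to the `error.details.error_code` path described above; real responses likely carry additional fields. It uses `sed` to avoid extra dependencies and assumes `error_code` appears once in the body.

```bash
# Hypothetical helper: print the error_code string from JSON on stdin.
# Assumption: the key appears once; a JSON parser is safer for general use.
error_code_of() {
  sed -n 's/.*"error_code"[[:space:]]*:[[:space:]]*"\([^"]*\)".*/\1/p'
}

# Trimmed, illustrative body (not a captured response).
body='{"error":{"details":{"error_code":"sandbox_egress_restricted"}}}'

case "$(printf '%s\n' "$body" | error_code_of)" in
  sandbox_egress_restricted)
    echo "retry from outside the sandbox or with unrestricted network access"
    ;;
  *)
    echo "handle as a general HTTP error"
    ;;
esac
```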

## Example

```bash
curl https://api.anthropic.com/v1/organizations/federation_issuers/$FEDERATION_ISSUER_ID/archive \
    -X POST \
    -H 'Content-Length: 0' \
    -H 'anthropic-version: 2026-10-21' \
    -H "Authorization: Bearer $ANTHROPIC_API_KEY"
```

### Response (200)

```json
{
  "id": "fdis_01SDCCSbTxrXDpWc1phhtcfK",
  "archived_at": "2019-12-27T18:11:19.117Z",
  "archived_by_actor_id": "archived_by_actor_id",
  "check_jti": true,
  "created_at": "2024-10-30T23:58:27.427722Z",
  "created_by_actor_id": "created_by_actor_id",
  "issuer_url": "https://token.actions.githubusercontent.com",
  "jwks": {
    "type": "discovery",
    "ca_cert_pem": "ca_cert_pem",
    "discovery_base": "discovery_base"
  },
  "jwks_polling_disabled_at": "2019-12-27T18:11:19.117Z",
  "max_jwt_lifetime_seconds": 0,
  "name": "github-actions",
  "poll_status": {
    "consecutive_failures": 0,
    "last_fetched_at": "2019-12-27T18:11:19.117Z",
    "next_poll_at": "2019-12-27T18:11:19.117Z"
  },
  "type": "federation_issuer",
  "updated_at": "2024-10-30T23:58:27.427722Z",
  "updated_by_actor_id": "updated_by_actor_id"
}
```
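
The `archived_at` field in this response can confirm both that the archive took effect and that a repeat call leaves the original timestamp unchanged. A minimal sketch, where the function names and `ANTHROPIC_OAUTH_TOKEN` are hypothetical and the `sed` extraction assumes `archived_at` appears once in the body:

```bash
# Hypothetical helper: archive the issuer and print archived_at
# (prints nothing if the field is null or absent).
# Assumes ANTHROPIC_OAUTH_TOKEN (placeholder name) holds an org:admin OAuth token.
archive_and_get_timestamp() {
  curl -s -X POST \
    "https://api.anthropic.com/v1/organizations/federation_issuers/$1/archive" \
    -H 'Content-Length: 0' \
    -H 'anthropic-version: 2026-10-21' \
    -H "Authorization: Bearer ${ANTHROPIC_OAUTH_TOKEN}" |
    sed -n 's/.*"archived_at"[[:space:]]*:[[:space:]]*"\([^"]*\)".*/\1/p'
}

# Hypothetical helper: succeed only if both calls return the same non-empty value.
verify_archive_is_stable() {
  local first second
  first=$(archive_and_get_timestamp "$1")
  second=$(archive_and_get_timestamp "$1")
  [ -n "$first" ] && [ "$first" = "$second" ]
}

# Usage: verify_archive_is_stable "$FEDERATION_ISSUER_ID" && echo "archived"
```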