---
title: Archive Federation Rule
url: https://platform.claude.com/docs/en/api/beta/organization/federation/rules/archive
---

# Archive Federation Rule

**POST** `/v1/organizations/federation_rules/{federation_rule_id}/archive`

**Requires an OAuth access token with the `org:admin` scope**, from `ant auth login --scope org:admin` or a workload identity federation rule; Admin API keys are not accepted. See [Manage WIF with the Admin API](https://platform.claude.com/docs/en/manage-claude/wif-admin-api?sdk=http).

Archive a federation rule.

Token exchange through this rule stops immediately. The operation is
idempotent: re-archiving returns the rule with its original `archived_at`.
Archiving clears the rule's workspace targeting (`workspace_id` and
`workspace_ids` are emptied). Tokens minted before the rule was archived
remain valid until they expire. With an OAuth token, you can manage rules
whose `oauth_scope` is `workspace:developer` or `workspace:inference`. For
other scopes, you may need a Console session. See
[Permissions and constraints](https://platform.claude.com/docs/en/manage-claude/wif-admin-api?sdk=http#permissions-and-constraints).
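
As a minimal sketch of the idempotent behavior, the functions below archive the same rule twice and compare the two `archived_at` values. The function names are hypothetical, `ANTHROPIC_AUTH_TOKEN` must hold an `org:admin` OAuth access token, and the `sed` extraction is a rough text match rather than a full JSON parse.

```bash
# Hypothetical helper: POST the archive request for rule ID $1.
# ANTHROPIC_AUTH_TOKEN must hold an org:admin OAuth access token.
archive_rule() {
  curl -sS --fail -X POST \
    "https://api.anthropic.com/v1/organizations/federation_rules/$1/archive" \
    -H 'Content-Length: 0' \
    -H 'anthropic-version: 2026-10-21' \
    -H "Authorization: Bearer $ANTHROPIC_AUTH_TOKEN"
}

# Hypothetical helper: print the string value of "archived_at" from JSON on
# stdin. Prints nothing when the field is null or missing.
archived_at_of() {
  sed -n 's/.*"archived_at"[[:space:]]*:[[:space:]]*"\([^"]*\)".*/\1/p'
}

# Hypothetical helper: archive twice and confirm the timestamp is unchanged.
archive_twice() {
  first_body=$(archive_rule "$1") || return 1
  second_body=$(archive_rule "$1") || return 1
  first=$(printf '%s\n' "$first_body" | archived_at_of)
  second=$(printf '%s\n' "$second_body" | archived_at_of)
  if [ -n "$first" ] && [ "$first" = "$second" ]; then
    echo "archived_at unchanged: $first"
  else
    echo "unexpected archived_at values: '$first' then '$second'" >&2
    return 1
  fi
}
```

Call it as `archive_twice "$FEDERATION_RULE_ID"`. Because a repeated call leaves `archived_at` unchanged, a script can retry the request after a network failure without first checking whether the earlier attempt succeeded.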

## Path parameters

- `federation_rule_id: string`

  ID of the federation rule to archive.

## Headers

- `"anthropic-version": optional string`

  The version of the Claude API you want to use.

  Read more about [versioning and version history](https://platform.claude.com/docs/en/api/versioning?sdk=http).

- `"anthropic-beta": optional array of AnthropicBeta`

  Optional header to specify the beta version(s) you want to use.

  - `string`

  - `"computer-use-2024-10-22"`

  - `"computer-use-2025-01-24"`

  - `"output-128k-2025-02-19"`

  - `"mcp-client-2025-04-04"`

  - `"mcp-client-2025-11-20"`

  - `"dev-full-thinking-2025-05-14"`

  - `"interleaved-thinking-2025-05-14"`

  - `"code-execution-2025-05-22"`

  - `"context-1m-2025-08-07"`

  - `"context-management-2025-06-27"`

  - `"model-context-window-exceeded-2025-08-26"`

  - `"fast-mode-2026-02-01"`

  - `"output-300k-2026-03-24"`

  - `"user-profiles-2026-03-24"`

  - `"user-profiles-2026-08-18"`

  - `"user-profiles-2026-09-04"`

  - `"advisor-tool-2026-03-01"`

  - `"managed-agents-2026-04-01"`

  - `"dreaming-2026-04-21"`

  - `"thinking-token-count-2026-05-13"`

  - `"server-side-fallback-2026-06-01"`

  - `"server-side-fallback-2026-07-01"`

  - `"fallback-credit-2026-06-01"`

  - `"fallback-credit-2026-07-01"`

  - `"agent-memory-2026-07-22"`

  - `"mid-conversation-tool-changes-2026-07-01"`

  - `"compact-2026-01-12"`

  - `"computer-use-2025-11-24"`

  - `"mcp-tunnels-2026-06-22"`

  - `"structured-outputs-2025-11-13"`

  - `"task-budgets-2026-03-13"`

  - `"thinking-display-updates-2026-08-18"`

  - `"mid-conversation-output-config-2026-07-01"`

  - `"thinking-binding-controls-2026-08-01"`

  - `"mid-conversation-system-clear-at-2026-08-21"`

  - `"compact-2026-09-04"`

  - `"inline-tools-2026-09-15"`

  - `"mcp-client-2026-09-15"`

  - `"ce-plugins-2026-09-01"`

  - `"spend-limit-reads-2026-09-26"`

  - `"telemetry-destinations-2026-08-11"`

  - `"webhooks-2026-10-07"`

  - `"admin-user-sign-out-2026-10-08"`

  - `"message-threads-2026-08-12"`

  - `"analytics-usage-cost-2026-08-24"`

  - `"experimental-claude-tag-2026-10-21"`

  - `"admin-ip-allowlist-2026-10-22"`

  - `"ce-claude-code-managed-settings-2026-10-06"`

  - `"ce-connectors-2026-09-16"`

  - `"ce-project-tags-2026-10-09"`

  - `"efs-2026-10-01"`

  - `"google-managed-data-controls-2026-09-01"`

  - `"mcp-client-2026-11-21"`

  - `"platform-efs-attestation-2026-11-05"`

  - `"resumption-2026-10-08"`

  - `"thinking-display-titles-2026-12-01"`

  - `"user-profiles-billing-2026-10-01"`
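
Because `anthropic-beta` is an array, several values can be sent in one header. The sketch below assumes they are joined with commas. The helper name is hypothetical, and the two values are picked from the list only for illustration; this page does not state that either one affects this endpoint.

```bash
# Hypothetical helper: join beta names into one comma-separated header line.
# The subshell keeps the IFS change from leaking into the calling shell.
beta_header() {
  ( IFS=,; printf 'anthropic-beta: %s\n' "$*" )
}

# Illustrative values only.
beta_header compact-2026-09-04 webhooks-2026-10-07
# prints: anthropic-beta: compact-2026-09-04,webhooks-2026-10-07
```

Pass the result to curl with `-H "$(beta_header compact-2026-09-04 webhooks-2026-10-07)"`.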

## Returns

- `BetaFederationRule object`

  Authorization rule binding an external OIDC identity to Anthropic.

  At token exchange, the rule evaluates its match conditions and mints an
  OAuth access token for the resolved target. The token is scoped to a single
  workspace where the rule is enabled; if the rule is enabled for more than
  one, the caller chooses the workspace at exchange time. For rules enabled
  via `workspace_ids` or `applies_to_all_workspaces`, the target service
  account must be a member of that workspace (it is implicitly a member of
  the default workspace). Rules carrying only the legacy `workspace_id`
  binding do not enforce this membership requirement.

  - `type: "federation_rule"`

    default: federation_rule

  - `id: string`

    Tagged ID of the federation rule.

  - `applies_to_all_workspaces: boolean`

    When true, this rule is enabled for every workspace in the organization, including workspaces created after the rule, and `workspace_ids` is ignored at exchange time.

  - `archived_at: string or null`

    If set, this rule is archived and rejects token exchange.

    format: date-time

  - `archived_by_actor_id: string or null`

    Tagged ID (`user_`/`svac_`) of the actor that archived this rule.

  - `attributes: map[string] or null`

    CEL expressions extracting named values from claims. Not yet supported; always null.

  - `created_at: string`

    When this rule was created.

    format: date-time

  - `created_by_actor_id: string or null`

    Tagged ID (`user_`/`svac_`) of the actor that created this rule.

  - `description: string or null`

    Optional free-text description.

  - `issuer_id: string`

    Tagged ID of the issuer whose tokens this rule accepts.

  - `issuer_name: string or null`

    Issuer's display name at read time.

  - `match: BetaFederationRuleMatch`

    Conditions the verified JWT must satisfy for this rule to apply. All populated matcher fields must pass.

    - `audience: optional string or null`

      Exact match against the `aud` claim (any element if array). When omitted, the JWT's `aud` must still equal Anthropic's expected audience for the issuer; setting this field overrides that default.

      maxLength: 1024

    - `claims: optional map[string] or null`

      Exact-match `{claim: value}` pairs against top-level claims. Only string-valued claims can be matched; use `condition` for non-string claims.

    - `condition: optional string or null`

      CEL expression over claims for logic the structural fields can't express. Must evaluate to a boolean and may reference only the `claims` variable; a constant-true expression (such as `true`) is rejected with 400.

      maxLength: 4096

    - `subject_prefix: optional string or null`

      Match the verified JWT `sub` claim. Exact match unless the value ends with `*`, in which case it is a prefix match. Example: `repo:my-org/my-repo:ref:refs/heads/main`.

      maxLength: 1024

  - `name: string`

    Admin-chosen slug identifier.

  - `oauth_scope: string`

    Space-separated OAuth scopes granted on the minted token.

  - `target: BetaServiceAccountTarget`

    What this rule targets. Check `type` before reading the other fields. Tokens minted via a rule whose target `type` is `service_account` act as that service account.

    - `type: "service_account"`

    - `service_account_id: string`

      Tagged ID of the service account to mint tokens for.

    - `service_account_name: optional string or null`

      Service account's display name at read time. Ignored on writes.

  - `token_lifetime_seconds: number`

    Lifetime in seconds of access tokens minted via this rule. Minted tokens are capped at `max(60, min(this value, 2 × remaining assertion validity))` seconds.

  - `updated_at: string`

    When this rule was last updated.

    format: date-time

  - `updated_by_actor_id: string or null`

    Tagged ID (`user_`/`svac_`) of the actor that last updated this rule.

  - `workspace_id: string or null`

    Legacy single-workspace binding. Prefer `workspace_ids` and the `/federation_rules/{federation_rule_id}/workspaces` sub-resource for managing workspace enablement.

  - `workspace_ids: array of string`

    Tagged IDs of the workspaces this rule is enabled for. May be empty for older rules that only carry the legacy `workspace_id` binding. Ignored at exchange time when `applies_to_all_workspaces` is true (the list may still be non-empty).
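
Three of the fields above describe exchange-time logic: the `token_lifetime_seconds` cap, `subject_prefix` matching, and workspace enablement. The sketch below restates those descriptions as local checks; it is not the server's implementation. The function names, argument order, and sample values are hypothetical, and the legacy `workspace_id` binding is left out.

```bash
# Hypothetical helper: max(60, min(lifetime, 2 * remaining validity)).
# $1 = token_lifetime_seconds, $2 = remaining assertion validity in seconds.
minted_lifetime() {
  cap=$(( 2 * $2 ))
  ttl=$(( $1 < cap ? $1 : cap ))
  echo $(( ttl > 60 ? ttl : 60 ))
}

# Hypothetical helper: exact match, or prefix match when $1 ends with "*".
# $1 = subject_prefix, $2 = the verified JWT sub claim.
subject_matches() {
  case $1 in
    *'*')
      prefix=${1%?}  # drop the trailing "*"
      case $2 in
        "$prefix"*) return 0 ;;
        *) return 1 ;;
      esac
      ;;
    *) [ "$1" = "$2" ] ;;
  esac
}

# Hypothetical helper: is the rule enabled for workspace $1?
# $2 = applies_to_all_workspaces, remaining arguments = workspace_ids.
# Ignores the legacy workspace_id binding.
enabled_for_workspace() {
  workspace=$1
  applies_to_all=$2
  shift 2
  if [ "$applies_to_all" = true ]; then
    return 0  # workspace_ids is ignored in this case
  fi
  for id in "$@"; do
    if [ "$id" = "$workspace" ]; then
      return 0
    fi
  done
  return 1
}

minted_lifetime 900 3600   # prints 900 (configured lifetime is smaller)
minted_lifetime 3600 600   # prints 1200 (capped at 2 x 600)
minted_lifetime 3600 10    # prints 60 (60-second floor applies)

if subject_matches 'repo:my-org/my-repo:*' 'repo:my-org/my-repo:ref:refs/heads/main'; then
  echo "subject matches"
fi
```

The lifetime cap bounds how long a token minted just before archiving can stay valid, since archiving does not revoke existing tokens.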

## Errors

Any method can also return the general [HTTP errors](https://platform.claude.com/docs/en/api/errors?sdk=http).

Each code below is the value of `error.details.error_code` in the response body.

- `sandbox_egress_restricted` (HTTP status 403)

  The request came from a Claude sandbox with restricted network access, which is not allowed to call this endpoint. Send it from outside the sandbox, or from a sandbox with unrestricted network access.
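
A client can branch on the HTTP status together with `error.details.error_code`. In this minimal sketch, the helper name and messages are hypothetical, the sample body is trimmed to the one documented field, and `sed` stands in for a real JSON parser.

```bash
# Hypothetical helper: $1 = HTTP status code, $2 = response body.
explain_response() {
  # Rough text match for the string value of "error_code".
  code=$(printf '%s\n' "$2" |
    sed -n 's/.*"error_code"[[:space:]]*:[[:space:]]*"\([^"]*\)".*/\1/p')
  case "$1:$code" in
    2*) echo "ok" ;;
    403:sandbox_egress_restricted)
      echo "blocked: retry from outside the restricted sandbox" ;;
    *) echo "HTTP $1 (error_code: ${code:-none})" ;;
  esac
}

# Sample body trimmed to the documented path (assumption for illustration).
explain_response 403 '{"error":{"details":{"error_code":"sandbox_egress_restricted"}}}'
# prints: blocked: retry from outside the restricted sandbox
```

To capture both inputs from a real call, add `-o body.json -w '%{http_code}'` to the curl command, then pass the printed status and the contents of `body.json`.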

## Example

```bash
curl https://api.anthropic.com/v1/organizations/federation_rules/$FEDERATION_RULE_ID/archive \
    -X POST \
    -H 'Content-Length: 0' \
    -H 'anthropic-version: 2026-10-21' \
    -H "Authorization: Bearer $ANTHROPIC_API_KEY"
```

### Response (200)

```json
{
  "id": "fdrl_01SDCCSbTxrXDpWc1phhtcfK",
  "applies_to_all_workspaces": true,
  "archived_at": "2019-12-27T18:11:19.117Z",
  "archived_by_actor_id": "archived_by_actor_id",
  "attributes": {
    "foo": "string"
  },
  "created_at": "2024-10-30T23:58:27.427722Z",
  "created_by_actor_id": "created_by_actor_id",
  "description": "description",
  "issuer_id": "issuer_id",
  "issuer_name": "issuer_name",
  "match": {
    "audience": "audience",
    "claims": {
      "foo": "string"
    },
    "condition": "condition",
    "subject_prefix": "subject_prefix"
  },
  "name": "prod-deploy-pipeline",
  "oauth_scope": "oauth_scope",
  "target": {
    "service_account_id": "svac_01SDCCSbTxrXDpWc1phhtcfK",
    "type": "service_account",
    "service_account_name": "service_account_name"
  },
  "token_lifetime_seconds": 0,
  "type": "federation_rule",
  "updated_at": "2024-10-30T23:58:27.427722Z",
  "updated_by_actor_id": "updated_by_actor_id",
  "workspace_id": "workspace_id",
  "workspace_ids": [
    "string"
  ]
}
```
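
A script can check the documented effects of archiving against the response body: `archived_at` is set and workspace targeting is cleared. `workspace_id` is a string or null and `workspace_ids` is an array, so this sketch accepts `null` or an empty string for the first and `[]` for the second. The helper name is hypothetical, and it matches text rather than parsing JSON.

```bash
# Hypothetical helper: read an archive response on stdin and check its state.
check_archived() {
  # Remove whitespace so compact and pretty-printed JSON match the same way.
  body=$(tr -d ' \t\r\n')
  case $body in
    *'"archived_at":"'*) ;;
    *) echo "archived_at is not set" >&2; return 1 ;;
  esac
  # workspace_id is a string or null; accept either empty form.
  case $body in
    *'"workspace_id":null'* | *'"workspace_id":""'*) ;;
    *) echo "workspace_id was not cleared" >&2; return 1 ;;
  esac
  # workspace_ids is an array; check that it is empty.
  case $body in
    *'"workspace_ids":[]'*) ;;
    *) echo "workspace_ids was not cleared" >&2; return 1 ;;
  esac
  echo "rule is archived"
}
```

Pipe the output of the curl command into `check_archived`; a nonzero exit status means one of the expected fields did not match.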