---
title: Archive Service Account
url: https://platform.claude.com/docs/en/api/beta/organization/service_accounts/archive
---

# Archive Service Account

**POST** `/v1/organizations/service_accounts/{service_account_id}/archive`

**Requires an OAuth access token with the `org:admin` scope**, obtained from `ant auth login --scope org:admin` or through a workload identity federation (WIF) rule. Admin API keys are not accepted. See [Manage WIF with the Admin API](https://platform.claude.com/docs/en/manage-claude/wif-admin-api?sdk=http).

Archive a service account.

This operation is idempotent: archiving an already archived service account
returns it with its original `archived_at`. The request is rejected with 400
if any live (non-archived) federation rule still targets this service account,
the same restriction that applies to archiving an issuer. Archive those rules
first, or change their target to another service account.
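
A minimal sketch of how a script might branch on these outcomes by HTTP status. The function name `archive_service_account` and the variable `ANTHROPIC_OAUTH_TOKEN` are hypothetical. A 400 may have other causes, so the message suggests checking federation rules rather than asserting they are the reason.

```bash
# Assumption: ANTHROPIC_OAUTH_TOKEN (hypothetical name) holds an OAuth access
# token with the org:admin scope.

# Hypothetical helper: archive one service account and report by HTTP status.
archive_service_account() {
  local id="$1" status
  # -o /dev/null discards the body; -w prints only the status code.
  status=$(curl -sS -o /dev/null -w '%{http_code}' \
    -X POST \
    -H 'Content-Length: 0' \
    -H 'anthropic-version: 2026-10-21' \
    -H "Authorization: Bearer $ANTHROPIC_OAUTH_TOKEN" \
    "https://api.anthropic.com/v1/organizations/service_accounts/$id/archive")
  case "$status" in
    # 200 covers both a first archive and a repeated one.
    200) echo "archived: $id" ;;
    400) echo "rejected: check for live federation rules targeting $id" >&2; return 1 ;;
    *)   echo "unexpected HTTP status: $status" >&2; return 2 ;;
  esac
}
```

Because the call is idempotent, a script can run `archive_service_account "$SERVICE_ACCOUNT_ID"` without first checking whether the account is already archived.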

## Path parameters

- `service_account_id: string`

  ID of the service account to archive.

## Headers

- `"anthropic-version": optional string`

  The version of the Claude API you want to use.

  Read more about [versioning and our version history](https://platform.claude.com/docs/en/api/versioning?sdk=http).

- `"anthropic-beta": optional array of AnthropicBeta`

  Optional header to specify the beta version(s) you want to use.

  - `string`

  - `"computer-use-2024-10-22"`

  - `"computer-use-2025-01-24"`

  - `"output-128k-2025-02-19"`

  - `"mcp-client-2025-04-04"`

  - `"mcp-client-2025-11-20"`

  - `"dev-full-thinking-2025-05-14"`

  - `"interleaved-thinking-2025-05-14"`

  - `"code-execution-2025-05-22"`

  - `"context-1m-2025-08-07"`

  - `"context-management-2025-06-27"`

  - `"model-context-window-exceeded-2025-08-26"`

  - `"fast-mode-2026-02-01"`

  - `"output-300k-2026-03-24"`

  - `"user-profiles-2026-03-24"`

  - `"user-profiles-2026-08-18"`

  - `"user-profiles-2026-09-04"`

  - `"advisor-tool-2026-03-01"`

  - `"managed-agents-2026-04-01"`

  - `"dreaming-2026-04-21"`

  - `"thinking-token-count-2026-05-13"`

  - `"server-side-fallback-2026-06-01"`

  - `"server-side-fallback-2026-07-01"`

  - `"fallback-credit-2026-06-01"`

  - `"fallback-credit-2026-07-01"`

  - `"agent-memory-2026-07-22"`

  - `"mid-conversation-tool-changes-2026-07-01"`

  - `"compact-2026-01-12"`

  - `"computer-use-2025-11-24"`

  - `"mcp-tunnels-2026-06-22"`

  - `"structured-outputs-2025-11-13"`

  - `"task-budgets-2026-03-13"`

  - `"thinking-display-updates-2026-08-18"`

  - `"mid-conversation-output-config-2026-07-01"`

  - `"thinking-binding-controls-2026-08-01"`

  - `"mid-conversation-system-clear-at-2026-08-21"`

  - `"compact-2026-09-04"`

  - `"inline-tools-2026-09-15"`

  - `"mcp-client-2026-09-15"`

  - `"ce-plugins-2026-09-01"`

  - `"spend-limit-reads-2026-09-26"`

  - `"telemetry-destinations-2026-08-11"`

  - `"webhooks-2026-10-07"`

  - `"admin-user-sign-out-2026-10-08"`

  - `"message-threads-2026-08-12"`

  - `"analytics-usage-cost-2026-08-24"`

  - `"experimental-claude-tag-2026-10-21"`

  - `"admin-ip-allowlist-2026-10-22"`

  - `"ce-claude-code-managed-settings-2026-10-06"`

  - `"ce-connectors-2026-09-16"`

  - `"ce-project-tags-2026-10-09"`

  - `"efs-2026-10-01"`

  - `"google-managed-data-controls-2026-09-01"`

  - `"mcp-client-2026-11-21"`

  - `"platform-efs-attestation-2026-11-05"`

  - `"resumption-2026-10-08"`

  - `"thinking-display-titles-2026-12-01"`

  - `"user-profiles-billing-2026-10-01"`

## Returns

- `BetaServiceAccount object`

  Named non-human identity within the caller's organization.

  A service account is purely an identity: a name plus an organization.
  Authorization is defined by whatever references it (federation rules).

  - `type: "service_account"`

    default: service_account

  - `id: string`

    Tagged ID of the service account.

  - `archived_at: string or null`

    When this service account was archived; `null` if it is not archived.

    format: date-time

  - `archived_by_actor_id: string or null`

    Tagged ID (`user_`/`svac_`) of the actor that archived this service account.

  - `created_at: string`

    When this service account was created.

    format: date-time

  - `created_by_actor_id: string or null`

    Tagged ID (`user_`/`svac_`) of the actor that created this service account.

  - `description: string or null`

    Optional free-text description.

  - `name: string`

    Slug identifier chosen by an admin.

  - `organization_role: "admin" or "developer"`

    Organization-level role. A token with the `org:admin` scope can do only what the service account's roles allow. Rules that grant `org:admin` are managed in the Console.

    - `"admin"`

    - `"developer"`

  - `updated_at: string`

    When this service account was last updated.

    format: date-time

  - `updated_by_actor_id: string or null`

    Tagged ID (`user_`/`svac_`) of the actor that last updated this service account.
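
A rough sketch of how a script might read two of these fields: `archived_at` to tell whether the account is archived, and the prefix of an actor ID to tell who acted. The helpers `is_archived` and `actor_kind` are hypothetical, the sample values are made up, and the mapping of `user_` to a user and `svac_` to a service account is inferred from the tagged ID prefixes.

```bash
# Hypothetical helper: succeeds when archived_at is a string rather than null.
# Reads the JSON response on stdin.
is_archived() {
  grep -Eq '"archived_at"[[:space:]]*:[[:space:]]*"'
}

# Hypothetical helper: classify an actor by its tagged ID prefix.
# Assumption: user_ marks a user and svac_ marks a service account.
actor_kind() {
  case "$1" in
    user_*) echo "user" ;;
    svac_*) echo "service_account" ;;
    *)      echo "unknown" ;;
  esac
}

# Made-up sample input.
if printf '%s\n' '{"archived_at": null}' | is_archived; then
  echo "archived"
else
  echo "active"          # this branch runs for the sample above
fi
actor_kind svac_example  # prints: service_account
```

Pattern matching is enough for a single flat field; a JSON parser such as `jq` is the safer choice for anything more involved.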

## Errors

Any method can also return the general [HTTP errors](https://platform.claude.com/docs/en/api/errors?sdk=http).

Each code below is the value of `error.details.error_code` in the response body.

- `api_key_requester_unconfirmed` (HTTP status 403)

  The API could not confirm that this request came from your organization, so it refused a change to an API key.

  - If you were updating an API key, the key did not change.

  - If you were archiving a service account, it is archived, but some of its API keys are not.

  - If you were removing a user, they are still a member, but they may be signed out and some of their API keys may be turned off.

  It is safe to send the same request again. If the error continues, contact Anthropic support and give them the `request_id` from this response.

- `sandbox_egress_restricted` (HTTP status 403)

  The request came from a Claude sandbox with restricted network access, and such sandboxes are not allowed to make this request. Send it from outside the sandbox, or from a sandbox with unrestricted network access.
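
Both codes share HTTP status 403, so a client has to read `error.details.error_code` to decide whether resending can help. A minimal sketch, assuming a bounded retry with a linear delay: the function name `archive_with_retry`, the variable `ANTHROPIC_OAUTH_TOKEN`, the default of three attempts, and the delay are all illustrative choices, not documented behavior.

```bash
# Assumption: ANTHROPIC_OAUTH_TOKEN (hypothetical name) holds an OAuth access
# token with the org:admin scope.

# Hypothetical helper: retry only on api_key_requester_unconfirmed.
# The attempt limit (default 3) and the linear delay are assumptions.
archive_with_retry() {
  local id="$1" max="${2:-3}" attempt=1 response status body code
  while :; do
    # -w appends the status code on its own line after the body.
    response=$(curl -sS -w '\n%{http_code}' \
      -X POST \
      -H 'Content-Length: 0' \
      -H 'anthropic-version: 2026-10-21' \
      -H "Authorization: Bearer $ANTHROPIC_OAUTH_TOKEN" \
      "https://api.anthropic.com/v1/organizations/service_accounts/$id/archive")
    status=$(printf '%s\n' "$response" | tail -n 1)
    body=$(printf '%s\n' "$response" | sed '$d')

    if [ "$status" = "200" ]; then
      printf '%s\n' "$body"
      return 0
    fi

    # Extract the value of the error_code key; empty if it is absent.
    code=$(printf '%s\n' "$body" |
      sed -n 's/.*"error_code"[[:space:]]*:[[:space:]]*"\([^"]*\)".*/\1/p')

    if [ "$code" = "api_key_requester_unconfirmed" ] && [ "$attempt" -lt "$max" ]; then
      sleep "$attempt"
      attempt=$((attempt + 1))
      continue
    fi

    # Give up and print the full error body for troubleshooting.
    printf '%s\n' "$body" >&2
    return 1
  done
}
```

`sandbox_egress_restricted` fails on the first attempt here, because resending from the same restricted sandbox would not change the outcome.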

## Example

```bash
curl https://api.anthropic.com/v1/organizations/service_accounts/$SERVICE_ACCOUNT_ID/archive \
    -X POST \
    -H 'Content-Length: 0' \
    -H 'anthropic-version: 2026-10-21' \
    -H "Authorization: Bearer $ANTHROPIC_API_KEY"
```

### Response (200)

```json
{
  "id": "svac_01SDCCSbTxrXDpWc1phhtcfK",
  "archived_at": "2019-12-27T18:11:19.117Z",
  "archived_by_actor_id": "archived_by_actor_id",
  "created_at": "2024-10-30T23:58:27.427722Z",
  "created_by_actor_id": "created_by_actor_id",
  "description": "description",
  "name": "ci-deploy-bot",
  "organization_role": "admin",
  "type": "service_account",
  "updated_at": "2024-10-30T23:58:27.427722Z",
  "updated_by_actor_id": "updated_by_actor_id"
}
```
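
The `archived_at` field in this response also offers a way to observe idempotency: two consecutive calls should report the same timestamp. A small sketch of that check, where `archived_at_of`, `check_idempotent`, and `ANTHROPIC_OAUTH_TOKEN` are hypothetical names.

```bash
# Assumption: ANTHROPIC_OAUTH_TOKEN (hypothetical name) holds an OAuth access
# token with the org:admin scope.

# Hypothetical helper: archive the account and print its archived_at value.
archived_at_of() {
  curl -sS \
    -X POST \
    -H 'Content-Length: 0' \
    -H 'anthropic-version: 2026-10-21' \
    -H "Authorization: Bearer $ANTHROPIC_OAUTH_TOKEN" \
    "https://api.anthropic.com/v1/organizations/service_accounts/$1/archive" |
    sed -n 's/.*"archived_at"[[:space:]]*:[[:space:]]*"\([^"]*\)".*/\1/p'
}

# Hypothetical helper: succeeds when both calls return the same non-empty value.
check_idempotent() {
  local first second
  first=$(archived_at_of "$1")
  second=$(archived_at_of "$1")
  [ -n "$first" ] && [ "$first" = "$second" ]
}
```

Running `check_idempotent "$SERVICE_ACCOUNT_ID"` archives the account, so use it only on one you intend to archive.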