---
title: Archive Session (Amazon Bedrock)
url: https://platform.claude.com/docs/en/api/beta/bedrock/sessions/archive
---

# Archive Session (Amazon Bedrock)

**POST** `/anthropic/v1/sessions/{session_id}/archive`

Archives a session and returns the session object.

## Path parameters

- `session_id: string`

  Unique identifier of the session to archive.
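
The path parameter can be checked on the client before a request is sent. This is a minimal sketch, assuming `session_id` follows the same `pattern` and `maxLength` that this page lists for the returned session's `id`. The helper `archive_path` and the sample ID are hypothetical.

```python
import re

# Assumption: the path parameter uses the constraints documented for the session `id`.
SESSION_ID_PATTERN = re.compile(r"^sesn_(local_)?01[1-9A-HJ-NP-Za-km-z]{22,}$")
SESSION_ID_MAX_LENGTH = 64


def archive_path(session_id: str) -> str:
    """Hypothetical helper: validate the ID and return the archive endpoint path."""
    too_long = len(session_id) > SESSION_ID_MAX_LENGTH
    # fullmatch also rejects a trailing newline, which `$` alone would tolerate.
    if too_long or not SESSION_ID_PATTERN.fullmatch(session_id):
        raise ValueError(f"not a valid session ID: {session_id!r}")
    return f"/anthropic/v1/sessions/{session_id}/archive"


# Hypothetical ID built only to satisfy the pattern; it names no real session.
sample_id = "sesn_01" + "A" * 22
print(archive_path(sample_id))
```

The character class excludes `0`, `O`, `I`, and `l`, so a check like this catches some transcription mistakes early. It cannot confirm that the session exists.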

## Headers

- `"anthropic-version": optional string`

  The version of the Claude API you want to use.

  See [versioning and version history](https://platform.claude.com/docs/en/api/versioning?sdk=http) for details.

- `"anthropic-beta": optional array of AnthropicBeta`

  This endpoint is in beta: although the header is typed as optional, requests must include `managed-agents-2026-04-01` in it.

  - `string`

  - `"computer-use-2024-10-22"`

  - `"computer-use-2025-01-24"`

  - `"output-128k-2025-02-19"`

  - `"mcp-client-2025-04-04"`

  - `"mcp-client-2025-11-20"`

  - `"dev-full-thinking-2025-05-14"`

  - `"interleaved-thinking-2025-05-14"`

  - `"code-execution-2025-05-22"`

  - `"context-1m-2025-08-07"`

  - `"context-management-2025-06-27"`

  - `"model-context-window-exceeded-2025-08-26"`

  - `"fast-mode-2026-02-01"`

  - `"output-300k-2026-03-24"`

  - `"user-profiles-2026-03-24"`

  - `"user-profiles-2026-08-18"`

  - `"user-profiles-2026-09-04"`

  - `"advisor-tool-2026-03-01"`

  - `"managed-agents-2026-04-01"`

  - `"dreaming-2026-04-21"`

  - `"thinking-token-count-2026-05-13"`

  - `"server-side-fallback-2026-06-01"`

  - `"server-side-fallback-2026-07-01"`

  - `"fallback-credit-2026-06-01"`

  - `"fallback-credit-2026-07-01"`

  - `"agent-memory-2026-07-22"`

  - `"mid-conversation-tool-changes-2026-07-01"`

  - `"compact-2026-01-12"`

  - `"computer-use-2025-11-24"`

  - `"mcp-tunnels-2026-06-22"`

  - `"structured-outputs-2025-11-13"`

  - `"task-budgets-2026-03-13"`

  - `"thinking-display-updates-2026-08-18"`

  - `"mid-conversation-output-config-2026-07-01"`

  - `"thinking-binding-controls-2026-08-01"`

  - `"mid-conversation-system-clear-at-2026-08-21"`

  - `"compact-2026-09-04"`

  - `"inline-tools-2026-09-15"`

  - `"mcp-client-2026-09-15"`

  - `"ce-plugins-2026-09-01"`

  - `"spend-limit-reads-2026-09-26"`

  - `"telemetry-destinations-2026-08-11"`

  - `"webhooks-2026-10-07"`

  - `"admin-user-sign-out-2026-10-08"`

  - `"message-threads-2026-08-12"`

  - `"analytics-usage-cost-2026-08-24"`

  - `"experimental-claude-tag-2026-10-21"`

  - `"admin-ip-allowlist-2026-10-22"`

  - `"ce-claude-code-managed-settings-2026-10-06"`

  - `"ce-connectors-2026-09-16"`

  - `"ce-project-tags-2026-10-09"`

  - `"efs-2026-10-01"`

  - `"google-managed-data-controls-2026-09-01"`

  - `"mcp-client-2026-11-21"`

  - `"platform-efs-attestation-2026-11-05"`

  - `"resumption-2026-10-08"`

  - `"thinking-display-titles-2026-12-01"`

  - `"user-profiles-billing-2026-10-01"`
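
The method, path, and headers above can be combined into one request. This sketch uses only the standard library: the base URL is a placeholder, `2026-10-21` is the API version, multiple betas are comma-separated, and authentication is left to the caller. The function names and parameters are hypothetical.

```python
import json
import urllib.request
from typing import Iterable, Mapping, Optional
from urllib.parse import quote

REQUIRED_BETA = "managed-agents-2026-04-01"


def build_archive_request(
    base_url: str,
    session_id: str,
    extra_betas: Iterable[str] = (),
    auth_headers: Optional[Mapping[str, str]] = None,
) -> urllib.request.Request:
    """Hypothetical helper: build (but do not send) the archive request."""
    # dict.fromkeys drops duplicates while keeping the required beta first.
    betas = list(dict.fromkeys([REQUIRED_BETA, *extra_betas]))
    headers = {
        "anthropic-version": "2026-10-21",
        "anthropic-beta": ",".join(betas),  # comma-separated list
        **(auth_headers or {}),  # the caller supplies credentials
    }
    path = f"/anthropic/v1/sessions/{quote(session_id, safe='')}/archive"
    # No body parameters are documented, so the POST carries no data.
    return urllib.request.Request(
        base_url.rstrip("/") + path, headers=headers, method="POST"
    )


def send(request: urllib.request.Request) -> dict:
    """Hypothetical helper: send the request and decode the JSON response."""
    with urllib.request.urlopen(request, timeout=30) as response:
        return json.load(response)


# Placeholder host and hypothetical session ID; nothing is sent here.
request = build_archive_request("https://example.invalid", "sesn_01" + "A" * 22)
print(request.get_method(), request.full_url)
```

Keeping construction separate from sending leaves room to sign the request or add credentials before it is passed to `send`.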

## Returns
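
Many fields in this response are unions distinguished by a `type` value, and some treat an absent or null value as a default. This sketch shows one way to read two of them: tool permission policies and the `web_fetch` URL source filters. The helper names, the `prefix/name` keys, the `"disabled"` label, and the sample data are hypothetical. Treating `default_config` as the setting for tools with no entry in `configs` is an assumption.

```python
from typing import Optional


def describe(config: dict) -> str:
    """Return the policy type, or the hypothetical label "disabled"."""
    return config["permission_policy"]["type"] if config["enabled"] else "disabled"


def tool_policies(agent: dict) -> dict:
    """Hypothetical helper: map each configured tool to its permission policy."""
    policies = {}
    for tool in agent["tools"]:
        if tool["type"] == "custom":
            # An absent policy on a custom tool means always_allow.
            policy = tool.get("permission_policy") or {"type": "always_allow"}
            policies[tool["name"]] = policy["type"]
            continue
        # The remaining toolset types carry `default_config` and `configs`.
        is_mcp = tool["type"] == "mcp_toolset"
        prefix = tool["mcp_server_name"] if is_mcp else tool["type"]
        # Assumption: the default covers tools not listed in `configs`.
        policies[f"{prefix}/*"] = describe(tool["default_config"])
        for config in tool["configs"]:
            policies[f"{prefix}/{config['name']}"] = describe(config)
    return policies


def contributes_urls(tool_filter: Optional[dict], tool_name: str) -> bool:
    """Hypothetical helper: may URLs in this tool's results be fetched?"""
    if tool_filter is None or tool_filter["type"] == "all":
        return True  # null allows every tool's results
    if tool_filter["type"] == "none":
        return False
    if tool_filter["type"] in ("only", "except"):
        # Names are compared exactly, so matching is case-sensitive.
        listed = tool_name in {ref["name"] for ref in tool_filter["tools"]}
        return listed if tool_filter["type"] == "only" else not listed
    raise ValueError(f"unknown filter type: {tool_filter['type']!r}")


# Hypothetical, trimmed-down `agent` object from a response.
agent = {
    "tools": [
        {
            "type": "agent_toolset_20260401",
            "default_config": {
                "enabled": True,
                "permission_policy": {"type": "always_allow"},
            },
            "configs": [
                {
                    "type": "bash",
                    "name": "bash",
                    "enabled": True,
                    "permission_policy": {"type": "always_ask"},
                }
            ],
        },
        {"type": "custom", "name": "lookup_order"},
    ]
}
only_search = {
    "type": "only",
    "tools": [{"type": "tool_reference", "name": "web_search"}],
}

print(tool_policies(agent))
print(contributes_urls(only_search, "web_fetch"))  # False
```

Raising on an unknown filter type avoids silently allowing URLs if the beta later adds a new variant.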

- `BetaManagedAgentsBedrockSession object`

  A Managed Agents `session` on Amazon Bedrock.

  - `type: "session"`

  - `id: string`

    Unique identifier of the session.

    maxLength: 64, pattern: `^sesn_(local_)?01[1-9A-HJ-NP-Za-km-z]{22,}$`

  - `agent: BetaManagedAgentsBedrockSessionAgent`

    The session's copy of its agent.

    - `type: "agent"`

    - `id: string`

      Unique identifier of the agent.

    - `description: string or null`

      Description of what the agent does. Null if unset.

    - `mcp_servers: array of BetaManagedAgentsGatewayMCPServer`

      MCP servers the agent connects to.

      - `BetaManagedAgentsAWSAgentCoreGatewayMCPServer object`

        MCP server connection through an Amazon Bedrock AgentCore gateway, as returned in API responses.

        - `type: "aws_agentcore_gateway"`

        - `gateway_arn: string`

          ARN of the gateway.

        - `name: string`

          Unique name of this server, referenced by `mcp_toolset` configurations.

    - `model: BetaManagedAgentsModelConfig`

      Model the agent uses.

      - `id: BetaManagedAgentsModel`

        The model that powers the agent.

        See [models](https://docs.anthropic.com/en/docs/models-overview) for additional details and options.

        - `"claude-opus-5-6"`

          Powerful intelligence for coding, knowledge work, and long-running agents

        - `"claude-sonnet-5-6"`

          Efficient model for coding and agents

        - `"claude-fable-5-2"`

          Built for the most ambitious work in coding, enterprise workflows, and the sciences

        - `"claude-haiku-5-5"`

          Fastest model for high-volume, real-time tasks

        - `"claude-sonnet-5-5"`

          Efficient model for coding and agents

        - `"claude-opus-5-5"`

          Powerful intelligence for coding, knowledge work, and long-running agents

        - `"claude-fable-5-1"`

          Frontier intelligence for ambitious tasks across coding, scientific discovery, and enterprise workflows

        - `"claude-sonnet-5"`

          Efficient model for coding and agents

        - `"claude-fable-5"`

          Next generation of intelligence for the hardest knowledge work and coding problems

        - `"claude-opus-5"`

          Powerful intelligence for long-running agents and coding

        - `"claude-opus-4-8"`

          Powerful intelligence for long-running agents and coding

        - `"claude-opus-4-7"`

          Powerful intelligence for long-running agents and coding

        - `"claude-opus-4-6"`

          Powerful intelligence for long-running agents and coding

        - `"claude-sonnet-4-6"`

          Best combination of speed and intelligence

        - `"claude-haiku-4-5"`

        - `"claude-haiku-4-5-20251001"`

        - `"claude-opus-4-5"`

          **Deprecated**: Reaches end-of-life on January 22, 2027. Migrate to `claude-opus-5-5`. See [model deprecations](https://docs.anthropic.com/en/docs/resources/model-deprecations) for more information.

          Powerful intelligence for long-running agents and coding

        - `"claude-opus-4-5-20251101"`

          **Deprecated**: Reaches end-of-life on January 22, 2027. Migrate to `claude-opus-5-5`. See [model deprecations](https://docs.anthropic.com/en/docs/resources/model-deprecations) for more information.

          Powerful intelligence for long-running agents and coding

        - `string`

      - `effort: optional BetaManagedAgentsEffortLow or BetaManagedAgentsEffortMedium or BetaManagedAgentsEffortHigh or 2 more`

        How hard Claude works on each inference call. An object whose `type` is one of `low`, `medium`, `high`, `xhigh`, or `max`. Always present; when not supplied, it is resolved to the per-model default at save time.

        - `BetaManagedAgentsEffortLow object`

          Low effort. Favors latency over reasoning depth.

          - `type: "low"`

        - `BetaManagedAgentsEffortMedium object`

          Medium effort. Balances latency and reasoning depth.

          - `type: "medium"`

        - `BetaManagedAgentsEffortHigh object`

          High effort. Favors reasoning depth.

          - `type: "high"`

        - `BetaManagedAgentsEffortXHigh object`

          Extra-high effort. Not all models accept this level.

          - `type: "xhigh"`

        - `BetaManagedAgentsEffortMax object`

          Maximum effort. Favors reasoning depth over latency.

          - `type: "max"`

      - `inference_geo: optional string`

        Geographic region for model inference. When unset, requests fall back to the workspace's `default_inference_geo`.

      - `speed: optional "standard" or "fast"`

        Inference speed mode. `fast` provides significantly faster output token generation at premium pricing. Defaults to `standard`. Not all models support `fast`; invalid combinations are rejected at create time.

        - `"standard"`

        - `"fast"`

    - `multiagent: BetaManagedAgentsBedrockSessionMultiagent or null`

      Resolved multiagent orchestration configuration. Null when the agent is single-threaded.

      - `BetaManagedAgentsBedrockSessionMultiagentCoordinator object`

        Resolved coordinator topology with full agent definitions for each roster member.

        - `type: "coordinator"`

        - `agents: array of BetaManagedAgentsBedrockSessionRosterEntry`

          Full `agent` definitions the coordinator may spawn as session threads.

          - `BetaManagedAgentsBedrockSessionThreadAgent object`

            Resolved `agent` definition for a single `session_thread` on Amazon Bedrock. Snapshot of the agent at thread creation time. The multiagent roster is not repeated here; read it from the session's `agent`.

            - `type: "agent"`

            - `id: string`

              Unique identifier of the agent.

            - `description: string or null`

              Description of what the agent does. Null if unset.

            - `mcp_servers: array of BetaManagedAgentsGatewayMCPServer`

              MCP servers the agent connects to.

              - `BetaManagedAgentsAWSAgentCoreGatewayMCPServer object`

                MCP server connection through an Amazon Bedrock AgentCore gateway, as returned in API responses.

            - `model: BetaManagedAgentsModelConfig`

              Model the agent uses.

            - `name: string`

              Human-readable name of the agent.

            - `skills: array of BetaManagedAgentsSandboxSkill`

              Folders of skills available to the agent, with `{session_id}` filled in.

              - `BetaManagedAgentsSandboxPathSkill object`

                A folder in the session's sandbox that contains skills, as returned in API responses.

                - `type: "sandbox_path"`

                - `path: string`

                  Absolute path of the folder.

              - `BetaManagedAgentsS3MountSkill object`

                An S3 folder that contains skills, as returned in API responses.

                - `type: "s3_mount"`

                - `mount_path: string`

                  Where the folder is mounted in the sandbox.

                - `region: string`

                  AWS Region of the bucket.

                - `s3_uri: string`

                  The S3 folder, with exactly one trailing `/`. `{session_id}` is returned as written.

            - `system: string or null`

              System prompt. Null if unset.

            - `tools: array of BetaManagedAgentsBedrockAgentTool`

              Tool configurations available to the agent.

              - `BetaManagedAgentsAgentToolset20260401 object`

                - `type: "agent_toolset_20260401"`

                - `configs: array of BetaManagedAgentsAgentToolConfig`

                  - `BetaManagedAgentsBashToolConfig object`

                    Configuration for the bash tool.

                    - `type: "bash"`

                    - `enabled: boolean`

                    - `name: "bash"`

                    - `permission_policy: BetaManagedAgentsAlwaysAllowPolicy or BetaManagedAgentsAlwaysAskPolicy or BetaManagedAgentsAutoPolicy`

                      Permission policy for tool execution.

                      - `BetaManagedAgentsAlwaysAllowPolicy object`

                        Tool calls are automatically approved without user confirmation.

                        - `type: "always_allow"`

                      - `BetaManagedAgentsAlwaysAskPolicy object`

                        Tool calls require user confirmation before execution.

                        - `type: "always_ask"`

                      - `BetaManagedAgentsAutoPolicy object`

                        The server decides each tool call individually, using the tool, its input, and the session content so far to judge whether the call is safe or high-risk. Safe calls evaluate to allow, and high-risk calls evaluate to deny. A call the server cannot judge evaluates to ask or, for some causes, to deny (for example, when the organization is out of credits or has reached a spend limit).

                        - `type: "auto"`

                  - `BetaManagedAgentsEditToolConfig object`

                    Configuration for the edit tool.

                    - `type: "edit"`

                    - `enabled: boolean`

                    - `name: "edit"`

                    - `permission_policy: BetaManagedAgentsAlwaysAllowPolicy or BetaManagedAgentsAlwaysAskPolicy or BetaManagedAgentsAutoPolicy`

                      Permission policy for tool execution.

                      - `BetaManagedAgentsAlwaysAllowPolicy object`

                        Tool calls are automatically approved without user confirmation.

                      - `BetaManagedAgentsAlwaysAskPolicy object`

                        Tool calls require user confirmation before execution.

                      - `BetaManagedAgentsAutoPolicy object`

                        The server decides each tool call individually, using the tool, its input, and the session content so far to judge whether the call is safe or high-risk. Safe calls evaluate to allow, and high-risk calls evaluate to deny. A call the server cannot judge evaluates to ask or, for some causes, to deny (for example, when the organization is out of credits or has reached a spend limit).

                  - `BetaManagedAgentsReadToolConfig object`

                    Configuration for the read tool.

                    - `type: "read"`

                    - `enabled: boolean`

                    - `name: "read"`

                    - `permission_policy: BetaManagedAgentsAlwaysAllowPolicy or BetaManagedAgentsAlwaysAskPolicy or BetaManagedAgentsAutoPolicy`

                      Permission policy for tool execution.

                      - `BetaManagedAgentsAlwaysAllowPolicy object`

                        Tool calls are automatically approved without user confirmation.

                      - `BetaManagedAgentsAlwaysAskPolicy object`

                        Tool calls require user confirmation before execution.

                      - `BetaManagedAgentsAutoPolicy object`

                        The server decides each tool call individually, using the tool, its input, and the session content so far to judge whether the call is safe or high-risk. Safe calls evaluate to allow, and high-risk calls evaluate to deny. A call the server cannot judge evaluates to ask or, for some causes, to deny (for example, when the organization is out of credits or has reached a spend limit).

                  - `BetaManagedAgentsWriteToolConfig object`

                    Configuration for the write tool.

                    - `type: "write"`

                    - `enabled: boolean`

                    - `name: "write"`

                    - `permission_policy: BetaManagedAgentsAlwaysAllowPolicy or BetaManagedAgentsAlwaysAskPolicy or BetaManagedAgentsAutoPolicy`

                      Permission policy for tool execution.

                      - `BetaManagedAgentsAlwaysAllowPolicy object`

                        Tool calls are automatically approved without user confirmation.

                      - `BetaManagedAgentsAlwaysAskPolicy object`

                        Tool calls require user confirmation before execution.

                      - `BetaManagedAgentsAutoPolicy object`

                        The server decides each tool call individually, using the tool, its input, and the session content so far to judge whether the call is safe or high-risk. Safe calls evaluate to allow, and high-risk calls evaluate to deny. A call the server cannot judge evaluates to ask or, for some causes, to deny (for example, when the organization is out of credits or has reached a spend limit).

                  - `BetaManagedAgentsGlobToolConfig object`

                    Configuration for the glob tool.

                    - `type: "glob"`

                    - `enabled: boolean`

                    - `name: "glob"`

                    - `permission_policy: BetaManagedAgentsAlwaysAllowPolicy or BetaManagedAgentsAlwaysAskPolicy or BetaManagedAgentsAutoPolicy`

                      Permission policy for tool execution.

                      - `BetaManagedAgentsAlwaysAllowPolicy object`

                        Tool calls are automatically approved without user confirmation.

                      - `BetaManagedAgentsAlwaysAskPolicy object`

                        Tool calls require user confirmation before execution.

                      - `BetaManagedAgentsAutoPolicy object`

                        The server decides each tool call individually, using the tool, its input, and the session content so far to judge whether the call is safe or high-risk. Safe calls evaluate to allow, and high-risk calls evaluate to deny. A call the server cannot judge evaluates to ask or, for some causes, to deny (for example, when the organization is out of credits or has reached a spend limit).

                  - `BetaManagedAgentsGrepToolConfig object`

                    Configuration for the grep tool.

                    - `type: "grep"`

                    - `enabled: boolean`

                    - `name: "grep"`

                    - `permission_policy: BetaManagedAgentsAlwaysAllowPolicy or BetaManagedAgentsAlwaysAskPolicy or BetaManagedAgentsAutoPolicy`

                      Permission policy for tool execution.

                      - `BetaManagedAgentsAlwaysAllowPolicy object`

                        Tool calls are automatically approved without user confirmation.

                      - `BetaManagedAgentsAlwaysAskPolicy object`

                        Tool calls require user confirmation before execution.

                      - `BetaManagedAgentsAutoPolicy object`

                        The server decides each tool call individually, using the tool, its input, and the session content so far to judge whether the call is safe or high-risk. Safe calls evaluate to allow, and high-risk calls evaluate to deny. A call the server cannot judge evaluates to ask or, for some causes, to deny (for example, when the organization is out of credits or has reached a spend limit).

                  - `BetaManagedAgentsWebFetchToolConfig object`

                    Configuration for the web_fetch tool.

                    - `type: "web_fetch"`

                    - `enabled: boolean`

                    - `name: "web_fetch"`

                    - `permission_policy: BetaManagedAgentsAlwaysAllowPolicy or BetaManagedAgentsAlwaysAskPolicy or BetaManagedAgentsAutoPolicy`

                      Permission policy for tool execution.

                      - `BetaManagedAgentsAlwaysAllowPolicy object`

                        Tool calls are automatically approved without user confirmation.

                      - `BetaManagedAgentsAlwaysAskPolicy object`

                        Tool calls require user confirmation before execution.

                      - `BetaManagedAgentsAutoPolicy object`

                        The server decides each tool call individually, using the tool, its input, and the session content so far to judge whether the call is safe or high-risk. Safe calls evaluate to allow, and high-risk calls evaluate to deny. A call the server cannot judge evaluates to ask or, for some causes, to deny (for example, when the organization is out of credits or has reached a spend limit).

                    - `url_sources: BetaManagedAgentsWebFetchURLSources or null`

                      Which sources contribute URLs the tool may fetch, always in the object form. Null when not set, which allows every source.

                      - `client_tool_results: BetaManagedAgentsWebFetchURLSourceToolFilter or null`

                        Which custom tools' results contribute URLs that may be fetched. Null when not set, which allows every custom tool's results.

                        - `BetaManagedAgentsWebFetchURLSourceAll object`

                          Every URL from this source may be fetched. This is the default.

                          - `type: "all"`

                        - `BetaManagedAgentsWebFetchURLSourceNone object`

                          This source contributes no URLs that may be fetched.

                          - `type: "none"`

                        - `BetaManagedAgentsWebFetchURLSourceOnly object`

                          Only the named tools' results contribute URLs that may be fetched.

                          - `type: "only"`

                          - `tools: array of BetaManagedAgentsWebFetchURLSourceToolReference`

                            The tools whose results contribute. Between 1 and 128 entries, each with a unique name. An empty list is rejected; use type `none` to exclude every tool's results.

                            - `type: "tool_reference"`

                              Must be "tool_reference".

                            - `name: string`

                              Name of the tool. Matching is exact and case-sensitive.

                              minLength: 1, maxLength: 128

                        - `BetaManagedAgentsWebFetchURLSourceExcept object`

                          Every tool's results contribute URLs that may be fetched, except the named tools' results.

                          - `type: "except"`

                          - `tools: array of BetaManagedAgentsWebFetchURLSourceToolReference`

                            The tools whose results do not contribute. Between 1 and 128 entries, each with a unique name. An empty list is rejected; use type `all` to include every tool's results.

                            - `type: "tool_reference"`

                              Must be "tool_reference".

                            - `name: string`

                              Name of the tool. Matching is exact and case-sensitive.

                              minLength: 1, maxLength: 128

                      - `server_tool_results: BetaManagedAgentsWebFetchURLSourceToolFilter or null`

                        Which of the `web_search` and `web_fetch` tools' results contribute URLs that may be fetched. Null when not set, which allows both.

                      - `user_input: BetaManagedAgentsWebFetchURLSourceUserInput or null`

                        Whether URLs in the text of user messages may be fetched. Null when not set, which allows them.

                        - `BetaManagedAgentsWebFetchURLSourceAll object`

                          Every URL from this source may be fetched. This is the default.

                        - `BetaManagedAgentsWebFetchURLSourceNone object`

                          This source contributes no URLs that may be fetched.

                    - `allowed_domains: optional array of string`

                    - `blocked_domains: optional array of string`

                    - `max_content_tokens: optional number or null`

                      format: int32

                  - `BetaManagedAgentsWebSearchToolConfig object`

                    Configuration for the web_search tool.

                    - `type: "web_search"`

                    - `enabled: boolean`

                    - `name: "web_search"`

                    - `permission_policy: BetaManagedAgentsAlwaysAllowPolicy or BetaManagedAgentsAlwaysAskPolicy or BetaManagedAgentsAutoPolicy`

                      Permission policy for tool execution.

                      - `BetaManagedAgentsAlwaysAllowPolicy object`

                        Tool calls are automatically approved without user confirmation.

                      - `BetaManagedAgentsAlwaysAskPolicy object`

                        Tool calls require user confirmation before execution.

                      - `BetaManagedAgentsAutoPolicy object`

                        The server decides each tool call individually, using the tool, its input, and the session content so far to judge whether the call is safe or high-risk. Safe calls evaluate to allow, and high-risk calls evaluate to deny. A call the server cannot judge evaluates to ask or, for some causes, to deny (for example, when the organization is out of credits or has reached a spend limit).

                    - `allowed_domains: optional array of string`

                    - `blocked_domains: optional array of string`

                    - `user_location: optional BetaManagedAgentsUserLocation or null`

                      Approximate user location for search result localization.

                      - `type: "approximate"`

                        Location precision. Only "approximate" is supported.

                      - `city: optional string or null`

                        City name.

                        minLength: 1, maxLength: 255

                      - `country: optional string or null`

                        Two-letter ISO 3166-1 country code, uppercase.

                        pattern: `^[A-Z]{2}$`

                      - `region: optional string or null`

                        Region or state name.

                        minLength: 1, maxLength: 255

                      - `timezone: optional string or null`

                        IANA timezone identifier, e.g. "America/Los_Angeles".

                        minLength: 1, maxLength: 255

                - `default_config: BetaManagedAgentsAgentToolsetDefaultConfig`

                  Resolved default configuration for agent tools.

                  - `enabled: boolean`

                  - `permission_policy: BetaManagedAgentsAlwaysAllowPolicy or BetaManagedAgentsAlwaysAskPolicy or BetaManagedAgentsAutoPolicy`

                    Permission policy for tool execution.

                    - `BetaManagedAgentsAlwaysAllowPolicy object`

                      Tool calls are automatically approved without user confirmation.

                    - `BetaManagedAgentsAlwaysAskPolicy object`

                      Tool calls require user confirmation before execution.

                    - `BetaManagedAgentsAutoPolicy object`

                      The server decides each tool call individually, using the tool, its input, and the session content so far to judge whether the call is safe or high-risk. Safe calls evaluate to allow, and high-risk calls evaluate to deny. A call the server cannot judge evaluates to ask or, for some causes, to deny (for example, when the organization is out of credits or has reached a spend limit).

              - `BetaManagedAgentsMCPToolset object`

                - `type: "mcp_toolset"`

                - `configs: array of BetaManagedAgentsMCPToolConfig`

                  - `enabled: boolean`

                  - `name: string`

                  - `permission_policy: BetaManagedAgentsAlwaysAllowPolicy or BetaManagedAgentsAlwaysAskPolicy or BetaManagedAgentsAutoPolicy`

                    Permission policy for tool execution.

                    - `BetaManagedAgentsAlwaysAllowPolicy object`

                      Tool calls are automatically approved without user confirmation.

                    - `BetaManagedAgentsAlwaysAskPolicy object`

                      Tool calls require user confirmation before execution.

                    - `BetaManagedAgentsAutoPolicy object`

                      The server decides each tool call individually, using the tool, its input, and the session content so far to judge whether the call is safe or high-risk. Safe calls evaluate to allow, and high-risk calls evaluate to deny. A call the server cannot judge evaluates to ask or, for some causes, to deny (for example, when the organization is out of credits or has reached a spend limit).

                - `default_config: BetaManagedAgentsMCPToolsetDefaultConfig`

                  Resolved default configuration for all tools from an MCP server.

                  - `enabled: boolean`

                  - `permission_policy: BetaManagedAgentsAlwaysAllowPolicy or BetaManagedAgentsAlwaysAskPolicy or BetaManagedAgentsAutoPolicy`

                    Permission policy for tool execution.

                    - `BetaManagedAgentsAlwaysAllowPolicy object`

                      Tool calls are automatically approved without user confirmation.

                    - `BetaManagedAgentsAlwaysAskPolicy object`

                      Tool calls require user confirmation before execution.

                    - `BetaManagedAgentsAutoPolicy object`

                      The server decides each tool call individually, using the tool, its input, and the session content so far to judge whether the call is safe or high-risk. Safe calls evaluate to allow, and high-risk calls evaluate to deny. A call the server cannot judge evaluates to ask or, for some causes, to deny (for example, when the organization is out of credits or has reached a spend limit).

                - `mcp_server_name: string`

              - `BetaManagedAgentsCustomTool object`

                A custom tool as returned in API responses.

                - `type: "custom"`

                - `description: string`

                - `input_schema: BetaManagedAgentsCustomToolInputSchema`

                  JSON Schema for custom tool input parameters.

                  - `type: "object"`

                  - `properties: optional map[unknown] or null`

                  - `required: optional array of string or null`

                - `name: string`

                - `permission_policy: optional BetaManagedAgentsAlwaysAllowPolicy or BetaManagedAgentsAlwaysAskPolicy or BetaManagedAgentsAutoPolicy`

                  Permission policy for this tool. May be absent when none was set; an absent policy means `always_allow`.

                  - `BetaManagedAgentsAlwaysAllowPolicy object`

                    Tool calls are automatically approved without user confirmation.

                  - `BetaManagedAgentsAlwaysAskPolicy object`

                    Tool calls require user confirmation before execution.

                  - `BetaManagedAgentsAutoPolicy object`

                    The server decides each tool call individually, using the tool, its input, and the session content so far to judge whether the call is safe or high-risk. Safe calls evaluate to allow, and high-risk calls evaluate to deny. A call the server cannot judge evaluates to ask or, for some causes, to deny (for example, when the organization is out of credits or has reached a spend limit).

              - `BetaManagedAgentsMemoryToolset20261030 object`

                The memory toolset of an agent, with every default filled in.

                - `type: "memory_toolset_20261030"`

                - `configs: array of BetaManagedAgentsMemoryToolConfig`

                  The entries sent in the request, in the same order. Empty if the request sent none.

                  - `type: BetaManagedAgentsMemoryToolName`

                    The same value as `name`.

                    - `"memory_list"`

                    - `"memory_read"`

                    - `"memory_search"`

                    - `"memory_write"`

                    - `"memory_str_replace"`

                    - `"memory_append"`

                    - `"memory_delete"`

                  - `enabled: boolean`

                  - `name: BetaManagedAgentsMemoryToolName`

                    Memory tool identifier. `memory_list`, `memory_read`, and `memory_search` are read tools; `memory_write`, `memory_str_replace`, `memory_append`, and `memory_delete` are write tools.

                  - `permission_policy: BetaManagedAgentsAlwaysAllowPolicy or BetaManagedAgentsAlwaysAskPolicy or BetaManagedAgentsAutoPolicy`

                    Permission policy for tool execution.

                    - `BetaManagedAgentsAlwaysAllowPolicy object`

                      Tool calls are automatically approved without user confirmation.

                    - `BetaManagedAgentsAlwaysAskPolicy object`

                      Tool calls require user confirmation before execution.

                    - `BetaManagedAgentsAutoPolicy object`

                      The server decides each tool call individually. Based on the tool, its input, and the session content so far, it allows calls it judges safe to execute and denies calls it judges high-risk. If the server cannot reach a judgment, the call evaluates to ask or, for some causes, to deny (for example, when the organization is out of credits or has reached a spend limit).

                - `default_config: BetaManagedAgentsAgentToolsetDefaultConfig`

                  Resolved default configuration for agent tools.

            - `version: number`

              Version of the agent the snapshot was taken from.

              format: int32

    - `name: string`

      Human-readable name of the agent.

    - `skills: array of BetaManagedAgentsSandboxSkill`

      Folders of skills available to the agent, with `{session_id}` filled in.

      - `BetaManagedAgentsSandboxPathSkill object`

        A folder in the session's sandbox that contains skills, as returned in API responses.

      - `BetaManagedAgentsS3MountSkill object`

        An S3 folder that contains skills, as returned in API responses.

    - `system: string or null`

      System prompt. Null if unset.

    - `tools: array of BetaManagedAgentsBedrockAgentTool`

      Tool configurations available to the agent.

      - `BetaManagedAgentsAgentToolset20260401 object`

      - `BetaManagedAgentsMCPToolset object`

      - `BetaManagedAgentsCustomTool object`

        A custom tool as returned in API responses.

      - `BetaManagedAgentsMemoryToolset20261030 object`

        The memory toolset of an agent, with every default filled in.

    - `version: number`

      Version of the agent the session was created from.

      format: int32

  - `archived_at: string or null`

    When the session was archived. Null if not archived.

    format: date-time

  - `budget: BetaManagedAgentsBudgetLimit or null`

    The session's enforced spend ceiling, or null when no budget is set. The field can also be absent, which likewise means no budget.

    - `type: "limit"`

    - `max_list_cost: BetaMonetaryAmount`

      Maximum list cost the session may accrue. List price is used regardless of any negotiated discount, so the cap takes effect no later than the point at which the actual charge reaches the same amount.

      - `amount: string`

        Amount in minor units of the currency, as an integer decimal string with no leading zeros: "2500" is $25.00 and "50" is fifty cents. The value is a string rather than a number so that no floating-point rounding is ever applied.

        maxLength: 19, pattern: ^(0|[1-9]\d*)$

      - `currency: BetaCurrency`

        Uppercase ISO 4217 currency code. `USD` is currently the only supported currency; the accepted set is closed and grows only when a new currency is priced.

  - `created_at: string`

    When the session was created.

    format: date-time

  - `created_by: BetaManagedAgentsCallerIdentity or null`

    The caller that created the session. Null when no creator was recorded.

    - `BetaManagedAgentsPersonActor object`

      A person who signed in through an identity provider.

      - `type: "person_actor"`

      - `issuer: string`

        The person's identity provider.

        maxLength: 512

      - `subject: string`

        The person's subject at that identity provider.

        maxLength: 1024

    - `BetaManagedAgentsRoleActor object`

      An IAM role.

      - `type: "role_actor"`

      - `arn: string`

        The IAM role's ARN.

        maxLength: 768

      - `role_id: string`

        The IAM role's unique ID.

        maxLength: 128

    - `BetaManagedAgentsIAMUserActor object`

      An IAM user.

      - `type: "iam_user_actor"`

      - `arn: string`

        The IAM user's ARN at the time of the request. Renaming the user changes its ARN but not its ID.

        maxLength: 768

      - `iam_user_id: string`

        The IAM user's unique ID.

        maxLength: 128

    - `BetaManagedAgentsRootUserActor object`

      The root user of an AWS account.

      - `type: "root_user_actor"`

      - `arn: string`

        The root user's ARN.

        maxLength: 768

  - `environment_id: string`

    ARN of the sandbox where the session's built-in tools run.

  - `metadata: map[string]`

    Arbitrary key-value metadata.

  - `outcome_evaluations: array of BetaManagedAgentsOutcomeEvaluationResource`

    Per-outcome evaluation state. Amazon Bedrock does not support outcomes, so the list is empty unless the session already holds one.

    - `type: "outcome_evaluation"`

    - `completed_at: string or null`

      When the outcome reached a terminal result. Null while `pending`/`running`/`evaluating`.

      format: date-time

    - `description: string`

      What the agent should produce.

    - `explanation: string or null`

      The grader's verdict text from the most recent evaluation. For `satisfied`, it explains why the criteria are met; for `needs_revision` (intermediate), what is missing; for `failed`, why the outcome is unrecoverable.

    - `iteration: number`

      0-indexed revision cycle the outcome is currently on.

      format: int32

    - `outcome_id: string`

      Server-generated `outc_` ID for this outcome.

    - `result: string`

      Current evaluation state: `pending` before the agent begins work, `running` while the agent produces or revises, and `evaluating` while the grader scores. `satisfied`, `max_iterations_reached`, `failed`, and `interrupted` are terminal.

  - `resource_arn: string or null`

    ARN of the session itself, not of an IAM role. It never changes. Null for a session that was created without one.

    maxLength: 512

  - `resources: array of BetaManagedAgentsBedrockSessionResource`

    Resources of the session's sandbox. They cannot be changed after the session is created.

    - `BetaManagedAgentsBedrockMemoryStoreResource object`

      A memory store attached to an agent session on Amazon Bedrock. `name` and `description` are copied from the memory store when the session is created.

      - `type: "memory_store"`

      - `id: string`

        Unique identifier of the resource.

        pattern: ^sesrsc_(local_)?01[1-9A-HJ-NP-Za-km-z]{22}$

      - `access: "read_write" or "read_only"`

        Access mode for the store. `read_write` if the request didn't set it.

        - `"read_write"`

        - `"read_only"`

      - `created_at: string`

        When the resource was created.

        format: date-time

      - `description: string`

        Description of the memory store when the session was created. Empty string when the store has none.

      - `instructions: string or null`

        Per-attachment guidance for the agent on how to use this store. Null if unset.

      - `memory_store_id: string`

        ID of the attached memory store (`memstore_...`).

      - `name: string`

        Display name of the memory store when the session was created.

      - `updated_at: string`

        When the resource was last updated.

        format: date-time

    - `BetaManagedAgentsS3MountResource object`

      An S3 folder mounted into the session's sandbox.

      - `type: "s3_mount"`

      - `id: string`

        Unique identifier of the resource.

        pattern: ^sesrsc_(local_)?01[1-9A-HJ-NP-Za-km-z]{22}$

      - `created_at: string`

        When the resource was created.

        format: date-time

      - `description: string or null`

        What the folder holds. Null if unset.

      - `instructions: string or null`

        How the agent should use the folder. Null if unset.

      - `is_output: boolean`

        Whether the agent writes finished work here.

      - `mount_as: "read_write" or "read_only"`

        The mode the folder is mounted in each time the sandbox starts, as set when the session was created. It does not report the folder's current mode.

        - `"read_write"`

        - `"read_only"`

      - `mount_path: string`

        Where the folder is mounted in the sandbox.

      - `region: string`

        AWS Region of the bucket.

      - `s3_uri: string`

        The S3 folder, with `{session_id}` filled in and exactly one trailing `/`.

      - `updated_at: string`

        When the resource was last updated.

        format: date-time

    - `BetaManagedAgentsS3ObjectResource object`

      One S3 object copied into the session's sandbox.

      - `type: "s3_object"`

      - `id: string`

        Unique identifier of the resource.

        pattern: ^sesrsc_(local_)?01[1-9A-HJ-NP-Za-km-z]{22}$

      - `created_at: string`

        When the resource was created.

        format: date-time

      - `description: string or null`

        What the file holds. Null if unset.

      - `instructions: string or null`

        How the agent should use the file. Null if unset.

      - `mount_path: string`

        Full path of the copied file in the sandbox.

      - `region: string`

        AWS Region of the bucket.

      - `s3_uri: string`

        The S3 object, with `{session_id}` filled in.

      - `updated_at: string`

        When the resource was last updated.

        format: date-time

    - `BetaManagedAgentsSandboxPathResource object`

      A folder or file that the session's sandbox already holds.

      - `type: "sandbox_path"`

      - `id: string`

        Unique identifier of the resource.

        pattern: ^sesrsc_(local_)?01[1-9A-HJ-NP-Za-km-z]{22}$

      - `created_at: string`

        When the resource was created.

        format: date-time

      - `description: string or null`

        What the path holds. Null if unset.

      - `instructions: string or null`

        How the agent should use the path. Null if unset.

      - `is_output: boolean`

        Whether the agent writes finished work here.

      - `path: string`

        Absolute path of the folder or file.

      - `updated_at: string`

        When the resource was last updated.

        format: date-time

  - `stats: BetaManagedAgentsSessionStats`

    Timing statistics for the session.

    - `active_seconds: optional number`

      Cumulative time in seconds the session spent in `running` status, summed over each thread's own active time. Excludes idle time.

      format: double

    - `duration_seconds: optional number`

      Elapsed time in seconds since the session was created. For terminated sessions, the value is frozen at the final update.

      format: double

  - `status: "rescheduling" or "running" or "idle" or "terminated"`

    Current status of the session.

    - `"rescheduling"`

      A transient error occurred, and the session is retrying automatically.

    - `"running"`

      The agent is actively executing.

    - `"idle"`

      The agent is waiting for input, such as a user message or a tool confirmation. Sessions start in `idle`.

    - `"terminated"`

      The session has ended, either because of an error or because it completed.

  - `title: string or null`

    Human-readable session title. Null until set.

  - `updated_at: string`

    When the session was last updated.

    format: date-time

  - `usage: BetaManagedAgentsSessionUsage`

    Cumulative usage for the session: tokens, active time, list cost, and server tool requests.

    - `active_seconds: optional number`

      Cumulative time in seconds during which the session had at least one thread in `running` status. Overlapping activity from concurrent threads is counted once, unlike `stats.active_seconds`, which sums each thread's own active time. This is the duration the session's runtime cost is priced on.

      format: double

    - `cache_creation: optional BetaManagedAgentsCacheCreationUsage`

      Tokens used to create prompt cache entries, broken down by cache TTL.

      - `ephemeral_1h_input_tokens: optional number`

        Tokens used to create 1-hour ephemeral cache entries.

        format: int64

      - `ephemeral_5m_input_tokens: optional number`

        Tokens used to create 5-minute ephemeral cache entries.

        format: int64

    - `cache_read_input_tokens: optional number`

      Total tokens read from the prompt cache.

      format: int64

    - `input_tokens: optional number`

      Total input tokens consumed across all turns.

      format: int64

    - `list_cost: optional BetaMonetaryAmount or null`

      Cumulative list cost of the session across all turns, priced at public list rates. Absent until cost tracking is available for the session.

    - `output_tokens: optional number`

      Total output tokens generated across all turns.

      format: int64

    - `server_tool_use: optional BetaManagedAgentsServerToolUsage or null`

      Cumulative server-executed tool usage across all turns. Absent until server-tool tracking is available for the session.

      - `web_fetch_requests: optional number`

        Number of server-executed web fetch requests.

        format: int32

      - `web_search_requests: optional number`

        Number of server-executed web search requests.

        format: int32

  - `working_directory: string`

    Absolute path in the sandbox where the session's built-in tools start.

  - `execution_identity: optional BetaManagedAgentsBedrockExecutionIdentity or null`

    The IAM role the session runs as, expressed as an object: `{"type": "aws_role", "role_arn": "<role ARN>"}`. The role is set when the session is created and does not change. It is not the execution role of the sandbox that `environment_id` names. This field is null only for a session stored with no role, which no request can create.

    - `BetaManagedAgentsAWSRoleExecutionIdentity object`

      An AWS IAM role principal as returned in API responses.

      - `type: "aws_role"`

      - `role_arn: string`

        The IAM role's ARN.
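
`budget.max_list_cost` and `usage.list_cost` both carry `amount` as a string of minor units. A minimal sketch of formatting it for display, assuming `USD` with two minor-unit digits; `format_usd` is a hypothetical helper, not part of the API.

```bash
# Hypothetical helper: render a minor-unit amount string as dollars.
# Assumption: the currency is USD, which has two minor-unit digits.
format_usd() {
  local amount="$1" dollars cents

  # Documented shape: no leading zeros, at most 19 digits.
  if ! printf '%s\n' "$amount" | grep -Eq '^(0|[1-9][0-9]{0,18})$'; then
    echo "invalid amount: $amount" >&2
    return 1
  fi

  # Left-pad to three digits so there is always a dollars part.
  while [ "${#amount}" -lt 3 ]; do
    amount="0$amount"
  done

  dollars=${amount%??}        # everything except the last two digits
  cents=${amount#"$dollars"}  # the last two digits
  printf '$%s.%s\n' "$dollars" "$cents"
}

format_usd 2500  # prints $25.00
format_usd 50    # prints $0.50
```

The helper uses string operations rather than arithmetic because a 19-digit amount can exceed the range of a signed 64-bit integer.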
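
Every entry in `resources` uses the same `id` pattern. A minimal sketch of checking a value against it, where `is_resource_id` is a hypothetical helper and the regular expression is copied from the schema.

```bash
# Hypothetical helper: succeeds if the argument matches the documented resource ID pattern.
# LC_ALL=C keeps the bracket ranges in ASCII order regardless of the user's locale.
is_resource_id() {
  printf '%s\n' "$1" |
    LC_ALL=C grep -Eq '^sesrsc_(local_)?01[1-9A-HJ-NP-Za-km-z]{22}$'
}

if is_resource_id "sesrsc_011CZkZB2nPq8yVxKdE4wQ1b"; then
  echo "valid"  # prints valid
fi
```

A match shows only that the string is well formed, not that the resource exists.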
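
`stats.active_seconds` and `usage.active_seconds` differ when threads run concurrently: the first sums each thread's time, and the second counts overlap once. A minimal sketch of that difference, assuming whole-second intervals. The `active_time` helper and its input intervals are hypothetical, and this illustrates the two definitions rather than the server's implementation.

```bash
# Hypothetical helper: reads "start end" pairs (one running interval per line,
# non-negative whole seconds) and prints the summed and the merged totals.
active_time() {
  sort -n | {
    summed=0
    merged=0
    covered_until=0
    while read -r start end; do
      # Per-thread sum: every interval counts in full.
      summed=$((summed + end - start))

      # Merged total: skip the part an earlier interval already covered.
      if [ "$start" -lt "$covered_until" ]; then
        start=$covered_until
      fi
      if [ "$end" -gt "$start" ]; then
        merged=$((merged + end - start))
        covered_until=$end
      fi
    done
    echo "stats=$summed usage=$merged"
  }
}

# Two made-up threads that overlap for 30 seconds.
printf '0 60\n30 90\n' | active_time  # prints stats=120 usage=90
```

In this case the session's runtime cost would be priced on the 90 seconds, not the 120.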

## Example

```bash
curl "https://bedrock.${AWS_REGION}.amazonaws.com/anthropic/v1/sessions/${SESSION_ID}/archive" \
    -X POST \
    -H 'anthropic-version: 2026-10-21' \
    -H 'anthropic-beta: managed-agents-2026-04-01' \
    --aws-sigv4 "aws:amz:$AWS_REGION:bedrock" \
    --user "$AWS_ACCESS_KEY_ID:$AWS_SECRET_ACCESS_KEY" \
    -H "x-amz-security-token: $AWS_SESSION_TOKEN"
```
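
The request above sends a session token, which only temporary AWS credentials have. A minimal sketch of a reusable wrapper that adds the header only when a token is set; `archive_session` is a hypothetical name, and the sketch assumes curl 7.76.0 or later for `--fail-with-body`.

```bash
# Hypothetical wrapper around the archive request.
# Assumption: AWS_REGION, AWS_ACCESS_KEY_ID, and AWS_SECRET_ACCESS_KEY are set.
archive_session() {
  local session_id="$1"

  # Collect the curl options in the positional parameters to preserve quoting.
  # --fail-with-body exits non-zero on HTTP errors but still prints the body.
  set -- -X POST --silent --show-error --fail-with-body \
    -H 'anthropic-version: 2026-10-21' \
    -H 'anthropic-beta: managed-agents-2026-04-01' \
    --aws-sigv4 "aws:amz:${AWS_REGION}:bedrock" \
    --user "${AWS_ACCESS_KEY_ID}:${AWS_SECRET_ACCESS_KEY}"

  # Send the security token header only when a session token is present.
  if [ -n "${AWS_SESSION_TOKEN:-}" ]; then
    set -- "$@" -H "x-amz-security-token: ${AWS_SESSION_TOKEN}"
  fi

  curl "$@" \
    "https://bedrock.${AWS_REGION}.amazonaws.com/anthropic/v1/sessions/${session_id}/archive"
}
```

For example, `archive_session "$SESSION_ID" > response.json` saves the response body and returns a non-zero status if the request fails.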

### Response (200)

```json
{
  "id": "sesn_011CZkZAtmR3yMPDzynEDxu7",
  "agent": {
    "id": "agent_011CZkYpogX7uDKUyvBTophP",
    "description": "A general-purpose starter agent.",
    "mcp_servers": [],
    "model": {
      "id": "us.anthropic.claude-sonnet-5-5",
      "effort": {
        "type": "low"
      },
      "inference_geo": "inference_geo",
      "speed": "standard"
    },
    "multiagent": null,
    "name": "My First Agent",
    "skills": [
      {
        "path": "/opt/company-skills",
        "type": "sandbox_path"
      }
    ],
    "system": "You are a general-purpose agent that can research, write code, run commands, and use connected tools to complete the user's task end to end.",
    "tools": [
      {
        "configs": [],
        "default_config": {
          "enabled": true,
          "permission_policy": {
            "type": "always_ask"
          }
        },
        "type": "agent_toolset_20260401"
      }
    ],
    "type": "agent",
    "version": 1
  },
  "archived_at": null,
  "budget": null,
  "created_at": "2026-03-15T10:00:00Z",
  "created_by": {
    "arn": "arn:aws:iam::111122223333:role/ExampleRole",
    "role_id": "AROAEXAMPLEID",
    "type": "role_actor"
  },
  "environment_id": "arn:aws:bedrock-agentcore:us-east-1:111122223333:runtime/example-sandbox-a1b2c3d4e5",
  "metadata": {
    "foo": "bar"
  },
  "outcome_evaluations": [],
  "resource_arn": null,
  "resources": [
    {
      "id": "sesrsc_011CZkZB2nPq8yVxKdE4wQ1b",
      "created_at": "2026-03-15T10:00:00Z",
      "description": "The finished claim report",
      "instructions": null,
      "is_output": true,
      "mount_as": "read_write",
      "mount_path": "/mnt/outputs",
      "region": "us-east-1",
      "s3_uri": "s3://acme-agents/outputs/sesn_011CZkZAtmR3yMPDzynEDxu7/",
      "type": "s3_mount",
      "updated_at": "2026-03-15T10:00:00Z"
    }
  ],
  "stats": {
    "active_seconds": 0,
    "duration_seconds": 0
  },
  "status": "idle",
  "title": "Claim 2291",
  "type": "session",
  "updated_at": "2026-03-15T10:00:00Z",
  "usage": {
    "active_seconds": 0,
    "cache_creation": {
      "ephemeral_1h_input_tokens": 0,
      "ephemeral_5m_input_tokens": 0
    },
    "cache_read_input_tokens": 0,
    "input_tokens": 0,
    "list_cost": {
      "amount": "2500",
      "currency": "USD"
    },
    "output_tokens": 0,
    "server_tool_use": {
      "web_fetch_requests": 0,
      "web_search_requests": 3
    }
  },
  "working_directory": "/mnt/workspace",
  "execution_identity": {
    "role_arn": "arn:aws:iam::111122223333:role/ExampleRole",
    "type": "aws_role"
  }
}
```
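
Several response fields are unions or can be null, so reading them means branching on `type` or supplying a fallback. A minimal sketch, assuming `jq` is installed; the three function names and the `"unknown"` and `"none"` fallbacks are hypothetical.

```bash
# Hypothetical helpers. Each reads the session JSON from standard input.

# Print each location where the agent writes finished work.
# Only s3_mount and sandbox_path resources have an is_output field.
output_locations() {
  jq -r '
    .resources[]
    | select(.is_output == true)
    | if .type == "s3_mount" then .s3_uri else .path end
  '
}

# Print who created the session. Person actors have an issuer and a subject;
# the other actor types have an ARN.
session_creator() {
  jq -r '
    .created_by
    | if . == null then "unknown"
      elif .type == "person_actor" then "\(.issuer) \(.subject)"
      else .arn end
  '
}

# Print the spend cap in minor units. A null or absent budget both yield "none".
budget_cap() {
  jq -r '.budget.max_list_cost.amount // "none"'
}
```

With the sample response saved as `response.json`, `output_locations < response.json` prints `s3://acme-agents/outputs/sesn_011CZkZAtmR3yMPDzynEDxu7/`, `session_creator < response.json` prints `arn:aws:iam::111122223333:role/ExampleRole`, and `budget_cap < response.json` prints `none`.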