---
title: Archive Session
url: https://platform.claude.com/docs/en/api/beta/sessions/archive
---

# Archive Session

See the [Amazon Bedrock version](/docs/en/api/http/beta/bedrock/sessions/archive.md) of this page.

**POST** `/v1/sessions/{session_id}/archive`

Archives the session identified by `session_id` and returns it as a `BetaManagedAgentsSession` object.

## Path parameters

- `session_id: string`

  ID of the session to archive.
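
As a minimal sketch, the path parameter can be substituted into the endpoint template like this. The host `https://api.anthropic.com` comes from the example request on this page, and `archive_url` and the sample session ID are hypothetical names used for illustration.

```python
from urllib.parse import quote

# API host, as in the example request on this page.
BASE_URL = "https://api.anthropic.com"


def archive_url(session_id: str) -> str:
    """Hypothetical helper: build the URL for POST /v1/sessions/{session_id}/archive."""
    if not session_id:
        # An empty ID would produce a malformed path ("/v1/sessions//archive").
        raise ValueError("session_id must be non-empty")
    # safe="" also percent-encodes "/", so the ID stays a single path segment.
    encoded_id = quote(session_id, safe="")
    return f"{BASE_URL}/v1/sessions/{encoded_id}/archive"


# "example-session-id" is a placeholder, not a real session ID format.
print(archive_url("example-session-id"))
```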

## Headers

- `"anthropic-version": optional string`

  The version of the Claude API you want to use.

  Read more about [versioning and version history](https://platform.claude.com/docs/en/api/versioning?sdk=http).

- `"anthropic-beta": optional array of AnthropicBeta`

  This endpoint is in beta, so requests must include `managed-agents-2026-04-01` in this header even though the header is listed as optional.

  - `string`

  - `"computer-use-2024-10-22"`

  - `"computer-use-2025-01-24"`

  - `"output-128k-2025-02-19"`

  - `"mcp-client-2025-04-04"`

  - `"mcp-client-2025-11-20"`

  - `"dev-full-thinking-2025-05-14"`

  - `"interleaved-thinking-2025-05-14"`

  - `"code-execution-2025-05-22"`

  - `"context-1m-2025-08-07"`

  - `"context-management-2025-06-27"`

  - `"model-context-window-exceeded-2025-08-26"`

  - `"fast-mode-2026-02-01"`

  - `"output-300k-2026-03-24"`

  - `"user-profiles-2026-03-24"`

  - `"user-profiles-2026-08-18"`

  - `"user-profiles-2026-09-04"`

  - `"advisor-tool-2026-03-01"`

  - `"managed-agents-2026-04-01"`

  - `"dreaming-2026-04-21"`

  - `"thinking-token-count-2026-05-13"`

  - `"server-side-fallback-2026-06-01"`

  - `"server-side-fallback-2026-07-01"`

  - `"fallback-credit-2026-06-01"`

  - `"fallback-credit-2026-07-01"`

  - `"agent-memory-2026-07-22"`

  - `"mid-conversation-tool-changes-2026-07-01"`

  - `"compact-2026-01-12"`

  - `"computer-use-2025-11-24"`

  - `"mcp-tunnels-2026-06-22"`

  - `"structured-outputs-2025-11-13"`

  - `"task-budgets-2026-03-13"`

  - `"thinking-display-updates-2026-08-18"`

  - `"mid-conversation-output-config-2026-07-01"`

  - `"thinking-binding-controls-2026-08-01"`

  - `"mid-conversation-system-clear-at-2026-08-21"`

  - `"compact-2026-09-04"`

  - `"inline-tools-2026-09-15"`

  - `"mcp-client-2026-09-15"`

  - `"ce-plugins-2026-09-01"`

  - `"spend-limit-reads-2026-09-26"`

  - `"telemetry-destinations-2026-08-11"`

  - `"webhooks-2026-10-07"`

  - `"admin-user-sign-out-2026-10-08"`

  - `"message-threads-2026-08-12"`

  - `"analytics-usage-cost-2026-08-24"`

  - `"experimental-claude-tag-2026-10-21"`

  - `"admin-ip-allowlist-2026-10-22"`

  - `"ce-claude-code-managed-settings-2026-10-06"`

  - `"ce-connectors-2026-09-16"`

  - `"ce-project-tags-2026-10-09"`

  - `"efs-2026-10-01"`

  - `"google-managed-data-controls-2026-09-01"`

  - `"mcp-client-2026-11-21"`

  - `"platform-efs-attestation-2026-11-05"`

  - `"resumption-2026-10-08"`

  - `"thinking-display-titles-2026-12-01"`

  - `"user-profiles-billing-2026-10-01"`

- `"anthropic-workspace-id": optional string`

  Optional header to select the Workspace for this request. The value is a Workspace ID (for example, `wrkspc_011CZkZaBF1tNoB5wlCeusgy`).

  Only needed for credentials that can act on more than one Workspace. A credential that belongs to a specific Workspace may omit it; if sent, it must match that Workspace.
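
The headers above can be combined into a request roughly as follows. This sketch uses the `https://api.anthropic.com` host, authentication through an `Authorization: Bearer` header, the version value `2026-10-21`, comma-separated beta names, and an empty request body. The helpers `build_archive_request` and `archive_session` are hypothetical.

```python
import json
import urllib.request
from typing import Iterable, Optional
from urllib.parse import quote

BASE_URL = "https://api.anthropic.com"  # API host.
API_VERSION = "2026-10-21"  # See the versioning page.
REQUIRED_BETA = "managed-agents-2026-04-01"  # Required by this endpoint.


def build_archive_request(
    session_id: str,
    api_key: str,
    workspace_id: Optional[str] = None,
    extra_betas: Iterable[str] = (),
) -> urllib.request.Request:
    """Hypothetical helper: build (but do not send) the archive request."""
    # Put the required beta first and drop duplicates while keeping order.
    betas = dict.fromkeys([REQUIRED_BETA, *extra_betas])
    headers = {
        "Authorization": f"Bearer {api_key}",
        "anthropic-version": API_VERSION,
        "anthropic-beta": ",".join(betas),  # Comma-separated list.
    }
    # Only needed for credentials that can act on more than one Workspace.
    if workspace_id is not None:
        headers["anthropic-workspace-id"] = workspace_id

    encoded_id = quote(session_id, safe="")
    url = f"{BASE_URL}/v1/sessions/{encoded_id}/archive"
    # No body is sent, since this page lists no body parameters.
    return urllib.request.Request(url, headers=headers, method="POST")


def archive_session(session_id: str, api_key: str, **options) -> dict:
    """Hypothetical helper: send the request and decode the returned session."""
    request = build_archive_request(session_id, api_key, **options)
    # urlopen raises urllib.error.HTTPError for error status codes.
    with urllib.request.urlopen(request, timeout=30) as response:
        return json.load(response)
```

Building the request separately from sending it keeps the header logic inspectable without network access. A credential scoped to a single Workspace can leave `workspace_id` unset.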

## Returns
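
Many fields in the returned session are unions distinguished by a `type` value, and several treat a null or absent value as a documented default. This sketch shows one way a client might read a few of them from the decoded JSON. The field names and defaults come from the schema on this page; the helper functions and the sample agent values are hypothetical.

```python
from typing import List, Optional


def execution_principal(agent: dict) -> str:
    """Hypothetical helper: return the role ARN, or "service_account"."""
    identity = agent["execution_identity"]  # Always present.
    if identity["type"] == "aws_role":
        return identity["role_arn"]
    return identity["type"]


def saved_subagent_names(agent: dict) -> List[str]:
    """Hypothetical helper: names of saved agents this agent can spawn."""
    multiagent = agent["multiagent"]
    if multiagent is None:  # Single-threaded agent.
        return []
    if multiagent["type"] == "coordinator":
        # The roster mixes agents with advisor entries, which have no name.
        return [a["name"] for a in multiagent["agents"] if a["type"] == "agent"]
    if multiagent["type"] == "multiagent_20261001":
        subagents = multiagent["subagents"]
        if subagents["type"] == "enabled":
            return [a["name"] for a in subagents["predefined_agents"]]
        return []
    raise ValueError(f"unknown multiagent type: {multiagent['type']}")


def custom_tool_policy(tool: dict) -> str:
    """Hypothetical helper: an absent policy means always_allow."""
    return tool.get("permission_policy", {"type": "always_allow"})["type"]


def results_contribute_urls(tool_filter: Optional[dict], tool_name: str) -> bool:
    """Hypothetical helper: evaluate a web_fetch URL-source tool filter."""
    if tool_filter is None or tool_filter["type"] == "all":
        return True
    if tool_filter["type"] == "none":
        return False
    # Tool names are compared exactly (case-sensitive).
    listed = any(ref["name"] == tool_name for ref in tool_filter["tools"])
    if tool_filter["type"] == "only":
        return listed
    if tool_filter["type"] == "except":
        return not listed
    raise ValueError(f"unknown filter type: {tool_filter['type']}")


# Hypothetical, abbreviated agent snapshot; real responses carry more fields.
sample_agent = {
    "execution_identity": {"type": "service_account"},
    "multiagent": {
        "type": "coordinator",
        "agents": [
            {"type": "agent", "name": "example-researcher"},
            {"type": "advisor", "model": "claude-opus-5-5"},
        ],
    },
}
print(execution_principal(sample_agent))
print(saved_subagent_names(sample_agent))
```

Raising on an unrecognized `type` in the multiagent and filter helpers surfaces schema changes early, which seems prudent for a beta endpoint.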

- `BetaManagedAgentsSession object`

  A Managed Agents `session`.

  - `type: "session"`

  - `id: string`

  - `agent: BetaManagedAgentsSessionAgent`

    Resolved `agent` definition for a `session`. Snapshot of the `agent` at `session` creation time.

    - `type: "agent"`

    - `id: string`

    - `description: string or null`

    - `execution_identity: BetaManagedAgentsExecutionIdentity`

      Execution principal copied from the agent at session creation. Always present; the value is `{"type": "service_account"}` when runs carry no customer-named principal.

      - `BetaManagedAgentsAWSRoleExecutionIdentity object`

        An AWS IAM role principal as returned in API responses.

        - `type: "aws_role"`

        - `role_arn: string`

          The IAM role's ARN.

      - `BetaManagedAgentsServiceAccountExecutionIdentity object`

        The Anthropic-managed service account as returned in API responses.

        - `type: "service_account"`

    - `mcp_servers: array of BetaManagedAgentsMCPServerURLDefinition`

      - `type: "url"`

      - `name: string`

      - `url: string`

    - `model: BetaManagedAgentsModelConfig`

      Model identifier and configuration.

      - `id: BetaManagedAgentsModel`

        The model that will power your agent.

        See [models](https://docs.anthropic.com/en/docs/models-overview) for additional details and options.

        - `"claude-opus-5-6"`

          Powerful intelligence for coding, knowledge work, and long-running agents

        - `"claude-sonnet-5-6"`

          Efficient model for coding and agents

        - `"claude-fable-5-2"`

          Built for the most ambitious work in coding, enterprise workflows, and the sciences

        - `"claude-haiku-5-5"`

          Fastest model for high-volume, real-time tasks

        - `"claude-sonnet-5-5"`

          Efficient model for coding and agents

        - `"claude-opus-5-5"`

          Powerful intelligence for coding, knowledge work, and long-running agents

        - `"claude-fable-5-1"`

          Frontier intelligence for ambitious tasks across coding, scientific discovery, and enterprise workflows

        - `"claude-sonnet-5"`

          Efficient model for coding and agents

        - `"claude-fable-5"`

          Next generation of intelligence for the hardest knowledge work and coding problems

        - `"claude-opus-5"`

          Powerful intelligence for long-running agents and coding

        - `"claude-opus-4-8"`

          Powerful intelligence for long-running agents and coding

        - `"claude-opus-4-7"`

          Powerful intelligence for long-running agents and coding

        - `"claude-opus-4-6"`

          Powerful intelligence for long-running agents and coding

        - `"claude-sonnet-4-6"`

          Best combination of speed and intelligence

        - `"claude-haiku-4-5"`

        - `"claude-haiku-4-5-20251001"`

        - `"claude-opus-4-5"`

          **Deprecated**: Will reach end-of-life on January 22, 2027. Please migrate to `claude-opus-5-5`. See [model deprecations](https://docs.anthropic.com/en/docs/resources/model-deprecations) for more information.

          Powerful intelligence for long-running agents and coding

        - `"claude-opus-4-5-20251101"`

          **Deprecated**: Will reach end-of-life on January 22, 2027. Please migrate to `claude-opus-5-5`. See [model deprecations](https://docs.anthropic.com/en/docs/resources/model-deprecations) for more information.

          Powerful intelligence for long-running agents and coding

        - `string`

      - `effort: optional BetaManagedAgentsEffortLow or BetaManagedAgentsEffortMedium or BetaManagedAgentsEffortHigh or 2 more`

        How hard Claude works on each inference call. An object whose `type` is one of `low`, `medium`, `high`, `xhigh`, or `max`. Always present; when not supplied, it is resolved to the per-model default at save time.

        - `BetaManagedAgentsEffortLow object`

          Low effort. Favors latency over reasoning depth.

          - `type: "low"`

        - `BetaManagedAgentsEffortMedium object`

          Medium effort. Balances latency and reasoning depth.

          - `type: "medium"`

        - `BetaManagedAgentsEffortHigh object`

          High effort. Favors reasoning depth.

          - `type: "high"`

        - `BetaManagedAgentsEffortXHigh object`

          Extra-high effort. Not all models accept this level.

          - `type: "xhigh"`

        - `BetaManagedAgentsEffortMax object`

          Maximum effort. Favors reasoning depth over latency.

          - `type: "max"`

      - `inference_geo: optional string`

        Geographic region for model inference. When unset, requests fall back to the workspace's `default_inference_geo`.

      - `speed: optional "standard" or "fast"`

        Inference speed mode. `fast` provides significantly faster output token generation at premium pricing. Defaults to `standard`. Not all models support `fast`; invalid combinations are rejected at create time.

        - `"standard"`

        - `"fast"`

    - `multiagent: BetaManagedAgentsSessionMultiagent or null`

      Resolved multiagent orchestration configuration. Null when the agent is single-threaded.

      - `BetaManagedAgentsSessionMultiagentCoordinator object`

        Resolved coordinator topology with full agent definitions for each roster member.

        - `type: "coordinator"`

        - `agents: array of BetaManagedAgentsSessionThreadAgent or BetaManagedAgentsAdvisor`

          Full `agent` definitions the coordinator may spawn as session threads.

          - `BetaManagedAgentsSessionThreadAgent object`

            Resolved `agent` definition for a single `session_thread`. Snapshot of the agent at thread creation time. The multiagent roster is not repeated here; read it from `Session.agent`.

            - `type: "agent"`

            - `id: string`

            - `description: string or null`

            - `execution_identity: BetaManagedAgentsExecutionIdentity`

              Execution principal copied from the agent at session creation. Always present; the value is `{"type": "service_account"}` when runs carry no customer-named principal.

            - `mcp_servers: array of BetaManagedAgentsMCPServerURLDefinition`

              - `type: "url"`

              - `name: string`

              - `url: string`

            - `model: BetaManagedAgentsModelConfig`

              Model identifier and configuration.

            - `name: string`

            - `skills: array of BetaManagedAgentsAnthropicSkill or BetaManagedAgentsCustomSkill`

              - `BetaManagedAgentsAnthropicSkill object`

                A resolved Anthropic-managed skill.

                - `type: "anthropic"`

                - `skill_id: string`

                - `version: string`

              - `BetaManagedAgentsCustomSkill object`

                A resolved user-created custom skill.

                - `type: "custom"`

                - `skill_id: string`

                - `version: string`

            - `system: string or null`

            - `tools: array of BetaManagedAgentsAgentToolset20260401 or BetaManagedAgentsMCPToolset or BetaManagedAgentsCustomTool`

              - `BetaManagedAgentsAgentToolset20260401 object`

                - `type: "agent_toolset_20260401"`

                - `configs: array of BetaManagedAgentsAgentToolConfig`

                  - `BetaManagedAgentsBashToolConfig object`

                    Configuration for the bash tool.

                    - `type: "bash"`

                    - `enabled: boolean`

                    - `name: "bash"`

                    - `permission_policy: BetaManagedAgentsAlwaysAllowPolicy or BetaManagedAgentsAlwaysAskPolicy or BetaManagedAgentsAutoPolicy`

                      Permission policy for tool execution.

                      - `BetaManagedAgentsAlwaysAllowPolicy object`

                        Tool calls are automatically approved without user confirmation.

                        - `type: "always_allow"`

                      - `BetaManagedAgentsAlwaysAskPolicy object`

                        Tool calls require user confirmation before execution.

                        - `type: "always_ask"`

                      - `BetaManagedAgentsAutoPolicy object`

                        The server decides each tool call individually. Based on the tool, its input, and the session content so far, it allows calls it judges safe and denies calls it judges high-risk. If the server cannot reach a judgment, the call evaluates to ask, or to deny for some causes (for example, when the organization is out of credits or has reached a spend limit).

                        - `type: "auto"`

                  - `BetaManagedAgentsEditToolConfig object`

                    Configuration for the edit tool.

                    - `type: "edit"`

                    - `enabled: boolean`

                    - `name: "edit"`

                    - `permission_policy: BetaManagedAgentsAlwaysAllowPolicy or BetaManagedAgentsAlwaysAskPolicy or BetaManagedAgentsAutoPolicy`

                      Permission policy for tool execution.

                      - `BetaManagedAgentsAlwaysAllowPolicy object`

                        Tool calls are automatically approved without user confirmation.

                      - `BetaManagedAgentsAlwaysAskPolicy object`

                        Tool calls require user confirmation before execution.

                      - `BetaManagedAgentsAutoPolicy object`

                        The server decides each tool call individually. Based on the tool, its input, and the session content so far, it allows calls it judges safe and denies calls it judges high-risk. If the server cannot reach a judgment, the call evaluates to ask, or to deny for some causes (for example, when the organization is out of credits or has reached a spend limit).

                  - `BetaManagedAgentsReadToolConfig object`

                    Configuration for the read tool.

                    - `type: "read"`

                    - `enabled: boolean`

                    - `name: "read"`

                    - `permission_policy: BetaManagedAgentsAlwaysAllowPolicy or BetaManagedAgentsAlwaysAskPolicy or BetaManagedAgentsAutoPolicy`

                      Permission policy for tool execution.

                      - `BetaManagedAgentsAlwaysAllowPolicy object`

                        Tool calls are automatically approved without user confirmation.

                      - `BetaManagedAgentsAlwaysAskPolicy object`

                        Tool calls require user confirmation before execution.

                      - `BetaManagedAgentsAutoPolicy object`

                        The server decides each tool call individually. Based on the tool, its input, and the session content so far, it allows calls it judges safe and denies calls it judges high-risk. If the server cannot reach a judgment, the call evaluates to ask, or to deny for some causes (for example, when the organization is out of credits or has reached a spend limit).

                  - `BetaManagedAgentsWriteToolConfig object`

                    Configuration for the write tool.

                    - `type: "write"`

                    - `enabled: boolean`

                    - `name: "write"`

                    - `permission_policy: BetaManagedAgentsAlwaysAllowPolicy or BetaManagedAgentsAlwaysAskPolicy or BetaManagedAgentsAutoPolicy`

                      Permission policy for tool execution.

                      - `BetaManagedAgentsAlwaysAllowPolicy object`

                        Tool calls are automatically approved without user confirmation.

                      - `BetaManagedAgentsAlwaysAskPolicy object`

                        Tool calls require user confirmation before execution.

                      - `BetaManagedAgentsAutoPolicy object`

                        The server decides each tool call individually. Based on the tool, its input, and the session content so far, it allows calls it judges safe and denies calls it judges high-risk. If the server cannot reach a judgment, the call evaluates to ask, or to deny for some causes (for example, when the organization is out of credits or has reached a spend limit).

                  - `BetaManagedAgentsGlobToolConfig object`

                    Configuration for the glob tool.

                    - `type: "glob"`

                    - `enabled: boolean`

                    - `name: "glob"`

                    - `permission_policy: BetaManagedAgentsAlwaysAllowPolicy or BetaManagedAgentsAlwaysAskPolicy or BetaManagedAgentsAutoPolicy`

                      Permission policy for tool execution.

                      - `BetaManagedAgentsAlwaysAllowPolicy object`

                        Tool calls are automatically approved without user confirmation.

                      - `BetaManagedAgentsAlwaysAskPolicy object`

                        Tool calls require user confirmation before execution.

                      - `BetaManagedAgentsAutoPolicy object`

                        The server decides each tool call individually. Based on the tool, its input, and the session content so far, it allows calls it judges safe and denies calls it judges high-risk. If the server cannot reach a judgment, the call evaluates to ask, or to deny for some causes (for example, when the organization is out of credits or has reached a spend limit).

                  - `BetaManagedAgentsGrepToolConfig object`

                    Configuration for the grep tool.

                    - `type: "grep"`

                    - `enabled: boolean`

                    - `name: "grep"`

                    - `permission_policy: BetaManagedAgentsAlwaysAllowPolicy or BetaManagedAgentsAlwaysAskPolicy or BetaManagedAgentsAutoPolicy`

                      Permission policy for tool execution.

                      - `BetaManagedAgentsAlwaysAllowPolicy object`

                        Tool calls are automatically approved without user confirmation.

                      - `BetaManagedAgentsAlwaysAskPolicy object`

                        Tool calls require user confirmation before execution.

                      - `BetaManagedAgentsAutoPolicy object`

                        The server decides each tool call individually. Based on the tool, its input, and the session content so far, it allows calls it judges safe and denies calls it judges high-risk. If the server cannot reach a judgment, the call evaluates to ask, or to deny for some causes (for example, when the organization is out of credits or has reached a spend limit).

                  - `BetaManagedAgentsWebFetchToolConfig object`

                    Configuration for the web_fetch tool.

                    - `type: "web_fetch"`

                    - `enabled: boolean`

                    - `name: "web_fetch"`

                    - `permission_policy: BetaManagedAgentsAlwaysAllowPolicy or BetaManagedAgentsAlwaysAskPolicy or BetaManagedAgentsAutoPolicy`

                      Permission policy for tool execution.

                      - `BetaManagedAgentsAlwaysAllowPolicy object`

                        Tool calls are automatically approved without user confirmation.

                      - `BetaManagedAgentsAlwaysAskPolicy object`

                        Tool calls require user confirmation before execution.

                      - `BetaManagedAgentsAutoPolicy object`

                        The server decides each tool call individually. Based on the tool, its input, and the session content so far, it allows calls it judges safe and denies calls it judges high-risk. If the server cannot reach a judgment, the call evaluates to ask, or to deny for some causes (for example, when the organization is out of credits or has reached a spend limit).

                    - `url_sources: BetaManagedAgentsWebFetchURLSources or null`

                      Which sources contribute URLs the tool may fetch, always in the object form. Null when not set, which allows every source.

                      - `client_tool_results: BetaManagedAgentsWebFetchURLSourceToolFilter or null`

                        Which custom tools' results contribute URLs that may be fetched. Null when not set, which allows every custom tool's results.

                        - `BetaManagedAgentsWebFetchURLSourceAll object`

                          Every URL from this source may be fetched. This is the default.

                          - `type: "all"`

                        - `BetaManagedAgentsWebFetchURLSourceNone object`

                          This source contributes no URLs that may be fetched.

                          - `type: "none"`

                        - `BetaManagedAgentsWebFetchURLSourceOnly object`

                          Only the named tools' results contribute URLs that may be fetched.

                          - `type: "only"`

                          - `tools: array of BetaManagedAgentsWebFetchURLSourceToolReference`

                            The tools whose results contribute. Between 1 and 128 entries, each with a unique name. An empty list is rejected; to exclude every tool's results, use the `none` filter instead.

                            - `type: "tool_reference"`

                              Must be "tool_reference".

                            - `name: string`

                              Name of the tool. Matching is exact and case-sensitive.

                              minLength: 1, maxLength: 128

                        - `BetaManagedAgentsWebFetchURLSourceExcept object`

                          Every tool's results contribute URLs that may be fetched, except the named tools' results.

                          - `type: "except"`

                          - `tools: array of BetaManagedAgentsWebFetchURLSourceToolReference`

                            The tools whose results do not contribute. Between 1 and 128 entries, each with a unique name. An empty list is rejected; to include every tool's results, use the `all` filter instead.

                            - `type: "tool_reference"`

                              Must be "tool_reference".

                            - `name: string`

                              Name of the tool. Matching is exact and case-sensitive.

                              minLength: 1, maxLength: 128

                      - `server_tool_results: BetaManagedAgentsWebFetchURLSourceToolFilter or null`

                        Which of the web_search and web_fetch tools' results contribute URLs that may be fetched. Null when not set, which allows both.

                      - `user_input: BetaManagedAgentsWebFetchURLSourceUserInput or null`

                        Whether URLs in the text of user messages may be fetched. Null when not set, which allows them.

                        - `BetaManagedAgentsWebFetchURLSourceAll object`

                          Every URL from this source may be fetched. This is the default.

                        - `BetaManagedAgentsWebFetchURLSourceNone object`

                          This source contributes no URLs that may be fetched.

                    - `allowed_domains: optional array of string`

                    - `blocked_domains: optional array of string`

                    - `max_content_tokens: optional number or null`

                      format: int32

                  - `BetaManagedAgentsWebSearchToolConfig object`

                    Configuration for the web_search tool.

                    - `type: "web_search"`

                    - `enabled: boolean`

                    - `name: "web_search"`

                    - `permission_policy: BetaManagedAgentsAlwaysAllowPolicy or BetaManagedAgentsAlwaysAskPolicy or BetaManagedAgentsAutoPolicy`

                      Permission policy for tool execution.

                      - `BetaManagedAgentsAlwaysAllowPolicy object`

                        Tool calls are automatically approved without user confirmation.

                      - `BetaManagedAgentsAlwaysAskPolicy object`

                        Tool calls require user confirmation before execution.

                      - `BetaManagedAgentsAutoPolicy object`

                        The server decides each tool call individually. Based on the tool, its input, and the session content so far, it allows calls it judges safe and denies calls it judges high-risk. If the server cannot reach a judgment, the call evaluates to ask, or to deny for some causes (for example, when the organization is out of credits or has reached a spend limit).

                    - `allowed_domains: optional array of string`

                    - `blocked_domains: optional array of string`

                    - `user_location: optional BetaManagedAgentsUserLocation or null`

                      Approximate user location for search result localization.

                      - `type: "approximate"`

                        Location precision. Only "approximate" is supported.

                      - `city: optional string or null`

                        City name.

                        minLength: 1, maxLength: 255

                      - `country: optional string or null`

                        Two-letter ISO 3166-1 country code, uppercase.

                        pattern: `^[A-Z]{2}$`

                      - `region: optional string or null`

                        Region or state name.

                        minLength: 1, maxLength: 255

                      - `timezone: optional string or null`

                        IANA timezone identifier, e.g. "America/Los_Angeles".

                        minLength: 1, maxLength: 255

                - `default_config: BetaManagedAgentsAgentToolsetDefaultConfig`

                  Resolved default configuration for agent tools.

                  - `enabled: boolean`

                  - `permission_policy: BetaManagedAgentsAlwaysAllowPolicy or BetaManagedAgentsAlwaysAskPolicy or BetaManagedAgentsAutoPolicy`

                    Permission policy for tool execution.

                    - `BetaManagedAgentsAlwaysAllowPolicy object`

                      Tool calls are automatically approved without user confirmation.

                    - `BetaManagedAgentsAlwaysAskPolicy object`

                      Tool calls require user confirmation before execution.

                    - `BetaManagedAgentsAutoPolicy object`

                      The server decides each tool call individually. Based on the tool, its input, and the session content so far, it allows calls it judges safe and denies calls it judges high-risk. If the server cannot reach a judgment, the call evaluates to ask, or to deny for some causes (for example, when the organization is out of credits or has reached a spend limit).

              - `BetaManagedAgentsMCPToolset object`

                - `type: "mcp_toolset"`

                - `configs: array of BetaManagedAgentsMCPToolConfig`

                  - `enabled: boolean`

                  - `name: string`

                  - `permission_policy: BetaManagedAgentsAlwaysAllowPolicy or BetaManagedAgentsAlwaysAskPolicy or BetaManagedAgentsAutoPolicy`

                    Permission policy for tool execution.

                    - `BetaManagedAgentsAlwaysAllowPolicy object`

                      Tool calls are automatically approved without user confirmation.

                    - `BetaManagedAgentsAlwaysAskPolicy object`

                      Tool calls require user confirmation before execution.

                    - `BetaManagedAgentsAutoPolicy object`

                      The server decides each tool call individually. Based on the tool, its input, and the session content so far, it allows calls it judges safe and denies calls it judges high-risk. If the server cannot reach a judgment, the call evaluates to ask, or to deny for some causes (for example, when the organization is out of credits or has reached a spend limit).

                - `default_config: BetaManagedAgentsMCPToolsetDefaultConfig`

                  Resolved default configuration for all tools from an MCP server.

                  - `enabled: boolean`

                  - `permission_policy: BetaManagedAgentsAlwaysAllowPolicy or BetaManagedAgentsAlwaysAskPolicy or BetaManagedAgentsAutoPolicy`

                    Permission policy for tool execution.

                    - `BetaManagedAgentsAlwaysAllowPolicy object`

                      Tool calls are automatically approved without user confirmation.

                    - `BetaManagedAgentsAlwaysAskPolicy object`

                      Tool calls require user confirmation before execution.

                    - `BetaManagedAgentsAutoPolicy object`

                      The server decides each tool call individually. Based on the tool, its input, and the session content so far, it allows calls it judges safe and denies calls it judges high-risk. If the server cannot reach a judgment, the call evaluates to ask, or to deny for some causes (for example, when the organization is out of credits or has reached a spend limit).

                - `mcp_server_name: string`

              - `BetaManagedAgentsCustomTool object`

                A custom tool as returned in API responses.

                - `type: "custom"`

                - `description: string`

                - `input_schema: BetaManagedAgentsCustomToolInputSchema`

                  JSON Schema for custom tool input parameters.

                  - `type: "object"`

                  - `properties: optional map[unknown] or null`

                  - `required: optional array of string or null`

                - `name: string`

                - `permission_policy: optional BetaManagedAgentsAlwaysAllowPolicy or BetaManagedAgentsAlwaysAskPolicy or BetaManagedAgentsAutoPolicy`

                  Permission policy for this tool. May be absent when none was set, in which case `always_allow` applies.

                  - `BetaManagedAgentsAlwaysAllowPolicy object`

                    Tool calls are automatically approved without user confirmation.

                  - `BetaManagedAgentsAlwaysAskPolicy object`

                    Tool calls require user confirmation before execution.

                  - `BetaManagedAgentsAutoPolicy object`

                    The server decides each tool call individually. Based on the tool, its input, and the session content so far, it allows calls it judges safe and denies calls it judges high-risk. If the server cannot reach a judgment, the call evaluates to ask, or to deny for some causes (for example, when the organization is out of credits or has reached a spend limit).

            - `version: number`

              format: int32

          - `BetaManagedAgentsAdvisor object`

            Platform advisor roster entry: a model the session's primary thread may consult mid-turn.

            - `type: "advisor"`

            - `model: string`

              The advisor model ID.

      - `BetaManagedAgentsSessionMultiagent20261001 object`

        Resolved multiagent configuration with three members (`advisor`, `subagents`, and `workflows`), as copied to the `session` at creation.

        - `type: "multiagent_20261001"`

        - `advisor: BetaManagedAgentsMultiagentAdvisor`

          Whether the session's primary thread can consult an advisor model.

          - `BetaManagedAgentsMultiagentAdvisorEnabled object`

            The session's primary thread can consult `model` mid-turn.

            - `type: "enabled"`

            - `model: string`

              The advisor model ID.

          - `BetaManagedAgentsMultiagentAdvisorDisabled object`

            The agent has no advisor.

            - `type: "disabled"`

        - `subagents: BetaManagedAgentsSessionMultiagentSubagents`

          Whether the agent can spawn session threads.

          - `BetaManagedAgentsSessionMultiagentSubagentsEnabled object`

            The agent can spawn session threads.

            - `type: "enabled"`

            - `inline_agents: BetaManagedAgentsMultiagentInlineAgents`

              Whether the agent can define inline (unsaved) agents when it spawns session threads.

              - `BetaManagedAgentsMultiagentInlineAgentsEnabled object`

                The agent can define inline agents.

                - `type: "enabled"`

              - `BetaManagedAgentsMultiagentInlineAgentsDisabled object`

                The agent cannot define inline agents.

                - `type: "disabled"`

            - `predefined_agents: array of BetaManagedAgentsSessionThreadAgent`

              Full `agent` definitions of the predefined agents: saved agents that this agent can spawn as session threads.

              - `type: "agent"`

              - `id: string`

              - `description: string or null`

              - `execution_identity: BetaManagedAgentsExecutionIdentity`

                Execution principal snapshotted from the agent at session creation. Always present; `{"type": "service_account"}` when runs carry no customer-named principal.

              - `mcp_servers: array of BetaManagedAgentsMCPServerURLDefinition`

              - `model: BetaManagedAgentsModelConfig`

                Model identifier and configuration.

              - `name: string`

              - `skills: array of BetaManagedAgentsAnthropicSkill or BetaManagedAgentsCustomSkill`

              - `system: string or null`

              - `tools: array of BetaManagedAgentsAgentToolset20260401 or BetaManagedAgentsMCPToolset or BetaManagedAgentsCustomTool`

              - `version: number`

                format: int32

          - `BetaManagedAgentsMultiagentSubagentsDisabled object`

            The agent cannot spawn session threads.

            - `type: "disabled"`

        - `workflows: BetaManagedAgentsSessionMultiagentWorkflows`

          Whether the agent can start workflow runs.

          - `BetaManagedAgentsSessionMultiagentWorkflowsEnabled object`

            The agent can start workflow runs.

            - `type: "enabled"`

            - `inline_agents: BetaManagedAgentsMultiagentInlineAgents`

              Whether a run's plan can define inline agents, which are not saved.

            - `predefined_agents: array of BetaManagedAgentsSessionThreadAgent`

              Full `agent` definitions of the predefined agents: saved agents that a run's plan can use.

              - `type: "agent"`

              - `id: string`

              - `description: string or null`

              - `execution_identity: BetaManagedAgentsExecutionIdentity`

                Execution principal snapshotted from the agent at session creation. Always present; `{"type": "service_account"}` when runs carry no customer-named principal.

              - `mcp_servers: array of BetaManagedAgentsMCPServerURLDefinition`

              - `model: BetaManagedAgentsModelConfig`

                Model identifier and configuration.

              - `name: string`

              - `skills: array of BetaManagedAgentsAnthropicSkill or BetaManagedAgentsCustomSkill`

              - `system: string or null`

              - `tools: array of BetaManagedAgentsAgentToolset20260401 or BetaManagedAgentsMCPToolset or BetaManagedAgentsCustomTool`

              - `version: number`

                format: int32

          - `BetaManagedAgentsMultiagentWorkflowsDisabled object`

            The agent cannot start workflow runs.

            - `type: "disabled"`

    - `name: string`

    - `skills: array of BetaManagedAgentsAnthropicSkill or BetaManagedAgentsCustomSkill`

      - `BetaManagedAgentsAnthropicSkill object`

        A resolved Anthropic-managed skill.

      - `BetaManagedAgentsCustomSkill object`

        A resolved user-created custom skill.

    - `system: string or null`

    - `tools: array of BetaManagedAgentsAgentToolset20260401 or BetaManagedAgentsMCPToolset or BetaManagedAgentsCustomTool`

      - `BetaManagedAgentsAgentToolset20260401 object`

      - `BetaManagedAgentsMCPToolset object`

      - `BetaManagedAgentsCustomTool object`

        A custom tool as returned in API responses.

    - `version: number`

      format: int32

  - `archived_at: string or null`

    When the session was archived. Null if not archived.

    format: date-time

  - `async_tools: BetaManagedAgentsSessionAsyncTools`

    Whether the agent can keep working and respond to messages while its tool calls run.

    - `BetaManagedAgentsSessionAsyncToolsEnabled object`

      The agent can keep working while its tool calls run.

      - `type: "enabled"`

    - `BetaManagedAgentsSessionAsyncToolsDisabled object`

      The agent waits for the results of its tool calls before resuming work.

      - `type: "disabled"`

  - `budget: BetaManagedAgentsBudgetLimit or null`

    The session's enforced spend ceiling, or null when no budget is set.

    - `type: "limit"`

    - `max_list_cost: BetaMonetaryAmount`

      Maximum list cost the session may accrue. List price is used regardless of any negotiated discount, so the cap fires at or before the point where the actual charge reaches this amount.

      - `amount: string`

        Amount in minor units of the currency, as an integer decimal string with no leading zeros: "2500" is $25.00 and "50" is $0.50. It is a string rather than a number so that no floating-point rounding is ever applied.

        maxLength: 19, pattern: ^(0|[1-9]\d*)$

      - `currency: BetaCurrency`

        Uppercase ISO 4217 currency code. Only `USD` is currently supported; the accepted set is closed and grows only when a new currency is priced.

  - `created_at: string`

    A timestamp in RFC 3339 format.

    format: date-time

  - `environment_id: string`

  - `metadata: map[string]`

  - `outcome_evaluations: array of BetaManagedAgentsOutcomeEvaluationResource`

    Per-outcome evaluation state. One entry per `define_outcome` event sent to the session.

    - `type: "outcome_evaluation"`

    - `completed_at: string or null`

      When the outcome reached a terminal result. Null while `result` is `pending`, `running`, or `evaluating`.

      format: date-time

    - `description: string`

      What the agent should produce.

    - `explanation: string or null`

      Grader's verdict text from the most recent evaluation. For `satisfied`, it explains why the criteria are met; for `needs_revision` (intermediate), what is missing; for `failed`, why the outcome is unrecoverable.

    - `iteration: number`

      The outcome's current revision cycle (0-indexed).

      format: int32

    - `outcome_id: string`

      Server-generated ID for this outcome, prefixed with `outc_`.

    - `result: string`

      Current evaluation state: `pending` before the agent begins work, `running` while the agent produces or revises output, and `evaluating` while the grader scores it. `satisfied`, `max_iterations_reached`, `failed`, and `interrupted` are terminal.

  - `resources: array of BetaManagedAgentsSessionResource`

    - `BetaManagedAgentsGitHubRepositoryResource object`

      - `type: "github_repository"`

      - `id: string`

      - `created_at: string`

        A timestamp in RFC 3339 format.

        format: date-time

      - `mount_path: string`

      - `updated_at: string`

        A timestamp in RFC 3339 format.

        format: date-time

      - `url: string`

      - `checkout: optional BetaManagedAgentsBranchCheckout or BetaManagedAgentsCommitCheckout or null`

        - `BetaManagedAgentsBranchCheckout object`

          - `type: "branch"`

          - `name: string`

            Branch name to check out.

            minLength: 1, maxLength: 255

        - `BetaManagedAgentsCommitCheckout object`

          - `type: "commit"`

          - `sha: string`

            Full commit SHA to check out.

            minLength: 7, maxLength: 64, pattern: ^[0-9a-fA-F]+$

    - `BetaManagedAgentsFileResource object`

      - `type: "file"`

      - `id: string`

      - `created_at: string`

        A timestamp in RFC 3339 format.

        format: date-time

      - `file_id: string`

      - `mount_path: string`

      - `updated_at: string`

        A timestamp in RFC 3339 format.

        format: date-time

    - `BetaManagedAgentsMemoryStoreResource object`

      A memory store attached to an agent session.

      - `type: "memory_store"`

      - `memory_store_id: string`

        The memory store ID (`memstore_...`). Must belong to the caller's organization and workspace.

        pattern: ^memstore_[a-zA-Z0-9_]+$

      - `access: optional "read_write" or "read_only" or null`

        Access mode for the mounted store. Defaults to `read_write`. `read_only` mounts the store as a read-only filesystem.

        - `"read_write"`

        - `"read_only"`

      - `description: optional string`

        Description of the memory store, snapshotted at attach time. Rendered into the agent's system prompt. Empty string when the store has no description.

      - `instructions: optional string or null`

        Per-attachment guidance for the agent on how to use this store. Rendered into the memory section of the system prompt. Maximum 4096 characters.

        maxLength: 4096

      - `mount_path: optional string or null`

        Filesystem path where the store is mounted in the session container, e.g. `/mnt/memory/user-preferences`. Derived from the store's name. Output-only.

      - `name: optional string or null`

        Display name of the memory store, snapshotted at attach time. Later edits to the store's name do not propagate to this resource.

  - `stats: BetaManagedAgentsSessionStats`

    Timing statistics for the session.

    - `active_seconds: optional number`

      Cumulative time in seconds spent in `running` status, summed across the session's threads. Excludes idle time.

      format: double

    - `duration_seconds: optional number`

      Elapsed time in seconds since session creation. For terminated sessions, the value is frozen at the final update.

      format: double

  - `status: "rescheduling" or "running" or "idle" or "terminated"`

    - `"rescheduling"`

      A transient error occurred, and the session is retrying automatically.

    - `"running"`

      Agent is actively executing.

    - `"idle"`

      Agent is waiting for input, including user messages or tool confirmations. Sessions start in `idle`.

    - `"terminated"`

      Session has ended because it either completed or hit an error.

  - `title: string or null`

  - `updated_at: string`

    A timestamp in RFC 3339 format.

    format: date-time

  - `usage: BetaManagedAgentsSessionUsage`

    Cumulative usage for the session: tokens, active time, list cost, and server-executed tool requests.

    - `active_seconds: optional number`

      Cumulative time in seconds during which the session had at least one thread in `running` status. Overlapping activity from concurrent threads is counted once, unlike `stats.active_seconds`, which sums each thread's own active time. The session's runtime cost is priced on this duration.

      format: double

    - `cache_creation: optional BetaManagedAgentsCacheCreationUsage`

      Tokens used to create prompt cache entries, broken down by cache TTL.

      - `ephemeral_1h_input_tokens: optional number`

        Tokens used to create 1-hour ephemeral cache entries.

        format: int64

      - `ephemeral_5m_input_tokens: optional number`

        Tokens used to create 5-minute ephemeral cache entries.

        format: int64

    - `cache_read_input_tokens: optional number`

      Total tokens read from prompt cache.

      format: int64

    - `input_tokens: optional number`

      Total input tokens consumed across all turns.

      format: int64

    - `list_cost: optional BetaMonetaryAmount or null`

      Cumulative list cost of the session across all turns, priced at public list rates. Absent until cost tracking is available for the session.

    - `output_tokens: optional number`

      Total output tokens generated across all turns.

      format: int64

    - `server_tool_use: optional BetaManagedAgentsServerToolUsage or null`

      Cumulative server-executed tool usage across all turns. Absent until server-tool tracking is available for the session.

      - `web_fetch_requests: optional number`

        Number of server-executed web fetch requests.

        format: int32

      - `web_search_requests: optional number`

        Number of server-executed web search requests.

        format: int32

  - `vault_ids: array of string`

    Vault IDs attached to the session at creation. Empty when no vaults were supplied.

  - `deployment_id: optional string or null`

    Deployment ID when the session was created from a deployment reference. Null otherwise.
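
The three tool permission policies can be summarized as a decision table. This is a minimal sketch of the documented outcomes, not the server's implementation. The function name and the judgment labels are hypothetical; `always_allow`, `always_ask`, and `auto` are the policy `type` values on this page.

```bash
# Hypothetical model of the documented policy outcomes.
# The judgment labels are illustrative names.
evaluate_tool_call() {
  local policy=$1 judgment=${2:-}
  case $policy in
    always_allow) echo allow ;;
    always_ask) echo ask ;;
    auto)
      case $judgment in
        safe) echo allow ;;
        high_risk) echo deny ;;
        # No judgment was reached, for a cause documented as leading to deny.
        out_of_credits | spend_limit_reached) echo deny ;;
        # No judgment was reached for some other cause: fall back to the user.
        *) echo ask ;;
      esac
      ;;
    *)
      echo "unknown policy: $policy" >&2
      return 1
      ;;
  esac
}

evaluate_tool_call auto safe        # allow
evaluate_tool_call auto high_risk   # deny
```

The two deny causes are only the examples this page gives, so the real set may be larger.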
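
A client can compare `usage.list_cost.amount` with `budget.max_list_cost.amount` to see whether a session has reached its ceiling. A 19-digit amount can exceed the signed 64-bit range, so this sketch compares the strings directly. The helper name is hypothetical, and it assumes both amounts are valid and share one currency.

```bash
# Hypothetical helper: succeed when amount $1 >= amount $2.
# Assumption: both arguments match ^(0|[1-9]\d*)$ and use the same currency.
amount_ge() {
  local a=$1 b=$2
  if (( ${#a} != ${#b} )); then
    # With no leading zeros, the longer string is the larger number.
    (( ${#a} > ${#b} ))
  else
    # For equal lengths, string order matches numeric order.
    [[ ! $a < $b ]]
  fi
}

list_cost=2500       # illustrative usage.list_cost.amount
max_list_cost=10000  # illustrative budget.max_list_cost.amount
if amount_ge "$list_cost" "$max_list_cost"; then
  echo "budget reached"
else
  echo "within budget"
fi
```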
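
Code that reads `outcome_evaluations` usually needs to know whether a `result` is final. This is a minimal sketch using the values named on this page; the function name and its output labels are hypothetical.

```bash
# Hypothetical helper: classify an outcome evaluation result.
classify_result() {
  case $1 in
    satisfied | max_iterations_reached | failed | interrupted) echo terminal ;;
    pending | running | evaluating) echo in_progress ;;
    # result is typed as a plain string, so handle unrecognized values separately.
    *) echo unknown ;;
  esac
}

classify_result satisfied    # terminal
classify_result evaluating   # in_progress
```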
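
The length and pattern constraints on the resource fields (`sha`, branch `name`, and `memory_store_id`) translate directly into checks. The helpers in this sketch are hypothetical and test format only, not whether the commit, branch, or store exists.

```bash
# Hypothetical format checks based on the documented constraints.

# sha: 7 to 64 hexadecimal characters.
is_commit_sha() {
  local pattern='^[0-9a-fA-F]{7,64}$'
  [[ $1 =~ $pattern ]]
}

# Branch name: 1 to 255 characters.
is_branch_name() {
  (( ${#1} >= 1 && ${#1} <= 255 ))
}

# memory_store_id: the memstore_ prefix, then letters, digits, or underscores.
is_memory_store_id() {
  local pattern='^memstore_[a-zA-Z0-9_]+$'
  [[ $1 =~ $pattern ]]
}

is_branch_name main && echo "valid branch name"
```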
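
The difference between `stats.active_seconds` and `usage.active_seconds` can be seen by computing both from the same set of thread activity intervals. This sketch models the definitions rather than the server's accounting; the function names, the `start:end` format, and the sample intervals are hypothetical.

```bash
# Assumption: intervals are "start:end" pairs of non-negative integer seconds.

# Per-thread sum, as described for stats.active_seconds.
sum_active() {
  local total=0 interval
  for interval in "$@"; do
    total=$(( total + ${interval#*:} - ${interval%:*} ))
  done
  echo "$total"
}

# Union of intervals, as described for usage.active_seconds.
union_active() {
  local total=0 covered_until=0 start end
  while IFS=: read -r start end; do
    # Skip the part of this interval that is already counted.
    if (( start < covered_until )); then
      start=$covered_until
    fi
    if (( end > start )); then
      total=$(( total + end - start ))
      covered_until=$end
    fi
  done < <(printf '%s\n' "$@" | sort -t: -k1,1n)
  echo "$total"
}

sum_active 0:60 30:90 120:150     # 150
union_active 0:60 30:90 120:150   # 120
```

The first two intervals overlap for 30 seconds, which the sum counts twice and the union counts once.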

## Example

```bash
# The request has no body, so Content-Length is 0.
curl "https://api.anthropic.com/v1/sessions/$SESSION_ID/archive" \
    -X POST \
    -H 'Content-Length: 0' \
    -H 'anthropic-version: 2026-10-21' \
    -H 'anthropic-beta: managed-agents-2026-04-01' \
    -H "Authorization: Bearer $ANTHROPIC_API_KEY"
```
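
In a script, it helps to validate inputs and surface HTTP errors as a non-zero exit status. This is a minimal sketch that wraps the same request; the function name `archive_session` is hypothetical, and the URL and headers are copied from the example.

```bash
# Hypothetical wrapper around the archive request.
archive_session() {
  local session_id=$1
  if [[ -z $session_id || -z ${ANTHROPIC_API_KEY:-} ]]; then
    echo "usage: ANTHROPIC_API_KEY=... archive_session SESSION_ID" >&2
    return 2
  fi
  # --fail makes curl exit non-zero on HTTP status 400 or higher.
  # --silent hides the progress meter; --show-error still prints errors.
  curl "https://api.anthropic.com/v1/sessions/$session_id/archive" \
    --fail --silent --show-error \
    -X POST \
    -H 'Content-Length: 0' \
    -H 'anthropic-version: 2026-10-21' \
    -H 'anthropic-beta: managed-agents-2026-04-01' \
    -H "Authorization: Bearer $ANTHROPIC_API_KEY"
}
```

For example, `archive_session "$SESSION_ID" > session.json` saves the returned session object.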

### Response (200)

```json
{
  "id": "sesn_011CZkZAtmR3yMPDzynEDxu7",
  "agent": {
    "id": "agent_011CZkYpogX7uDKUyvBTophP",
    "description": "A general-purpose starter agent.",
    "execution_identity": {
      "type": "service_account"
    },
    "mcp_servers": [
      {
        "name": "example-mcp",
        "type": "url",
        "url": "https://example-server.modelcontextprotocol.io/sse"
      }
    ],
    "model": {
      "id": "claude-opus-5-5",
      "effort": {
        "type": "low"
      },
      "inference_geo": "inference_geo",
      "speed": "standard"
    },
    "multiagent": null,
    "name": "My First Agent",
    "skills": [
      {
        "skill_id": "xlsx",
        "type": "anthropic",
        "version": "1"
      },
      {
        "skill_id": "skill_011CZkZFNu9hAbo3jZPRgTmx",
        "type": "custom",
        "version": "2"
      }
    ],
    "system": "You are a general-purpose agent that can research, write code, run commands, and use connected tools to complete the user's task end to end.",
    "tools": [
      {
        "configs": [],
        "default_config": {
          "enabled": true,
          "permission_policy": {
            "type": "always_ask"
          }
        },
        "type": "agent_toolset_20260401"
      }
    ],
    "type": "agent",
    "version": 1
  },
  "archived_at": null,
  "async_tools": {
    "type": "disabled"
  },
  "budget": null,
  "created_at": "2026-03-15T10:00:00Z",
  "environment_id": "env_011CZkZ9X2dpNyB7HsEFoRfW",
  "metadata": {},
  "outcome_evaluations": [
    {
      "completed_at": "2026-03-15T10:02:31Z",
      "description": "Produce a 2-page summary as summary.md",
      "explanation": "All five sections present with inline citations.",
      "iteration": 0,
      "outcome_id": "outc_011CZkZRSw2kEfs6ncTVmjxP",
      "result": "satisfied",
      "type": "outcome_evaluation"
    }
  ],
  "resources": [
    {
      "id": "sesrsc_011CZkZBJq5dWxk9fVLNcPht",
      "created_at": "2026-03-15T10:00:00Z",
      "file_id": "file_011CNha8iCJcU1wXNR6q4V8w",
      "mount_path": "/uploads/receipt.pdf",
      "type": "file",
      "updated_at": "2026-03-15T10:00:00Z"
    },
    {
      "id": "sesrsc_011CZkZCKr6eXym1gWMPdQiu",
      "created_at": "2026-03-15T10:00:00Z",
      "mount_path": "/workspace/example-repo",
      "type": "github_repository",
      "updated_at": "2026-03-15T10:00:00Z",
      "url": "https://github.com/example-org/example-repo",
      "checkout": {
        "name": "main",
        "type": "branch"
      }
    }
  ],
  "stats": {
    "active_seconds": 0,
    "duration_seconds": 0
  },
  "status": "idle",
  "title": "Order #1234 inquiry",
  "type": "session",
  "updated_at": "2026-03-15T10:00:00Z",
  "usage": {
    "active_seconds": 0,
    "cache_creation": {
      "ephemeral_1h_input_tokens": 0,
      "ephemeral_5m_input_tokens": 0
    },
    "cache_read_input_tokens": 0,
    "input_tokens": 0,
    "list_cost": {
      "amount": "2500",
      "currency": "USD"
    },
    "output_tokens": 0,
    "server_tool_use": {
      "web_fetch_requests": 0,
      "web_search_requests": 3
    }
  },
  "vault_ids": [
    "vlt_011CZkZDLs7fYzm1hXNPeRjv"
  ],
  "deployment_id": "deployment_id"
}
```
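
`archived_at` is null when a session is not archived, so a client can read it to check a session's archive state. This sketch uses a Bash regular expression to avoid dependencies; the function name and the sample payloads are hypothetical, and it assumes no other key in the response (for example in `metadata`) is named `archived_at`.

```bash
# Hypothetical helper: print archived_at, or fail when it is null or missing.
# Assumption: "archived_at" appears only as the top-level key.
archived_at() {
  local pattern='"archived_at"[[:space:]]*:[[:space:]]*"([^"]+)"'
  [[ $1 =~ $pattern ]] || return 1
  echo "${BASH_REMATCH[1]}"
}

archived_at '{"archived_at": "2026-03-15T10:00:00Z"}'        # 2026-03-15T10:00:00Z
archived_at '{"archived_at": null}' || echo "not archived"   # not archived
```

A JSON parser such as `jq` is the more robust choice when one is available.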
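
Monetary amounts such as `usage.list_cost.amount` are strings in minor units. This minimal sketch formats a `USD` amount by slicing the string, so no floating-point rounding occurs. The function name is hypothetical, and the two decimal places are specific to `USD`.

```bash
# Hypothetical helper: format a USD minor-unit string as dollars.
format_usd() {
  local amount=$1 pattern='^(0|[1-9][0-9]*)$'
  # Enforce the documented pattern and maxLength of 19.
  if (( ${#amount} > 19 )) || [[ ! $amount =~ $pattern ]]; then
    echo "invalid amount: $amount" >&2
    return 1
  fi
  # Pad to three digits so there is always a dollars part.
  while (( ${#amount} < 3 )); do
    amount="0$amount"
  done
  local split=$(( ${#amount} - 2 ))
  printf '$%s.%s\n' "${amount:0:split}" "${amount:split}"
}

format_usd 2500   # $25.00
format_usd 50     # $0.50
```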
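
The sample response has `"multiagent": null`. As a sketch assembled from the schema, not a captured response, a populated `multiagent_20261001` value could look like the fixture here. The variable name and the choice of enabled members are hypothetical, and the advisor model ID is reused from the sample response.

```bash
# Hypothetical fixture: advisor and subagents enabled, workflows disabled.
MULTIAGENT_FIXTURE=$(cat <<'JSON'
{
  "type": "multiagent_20261001",
  "advisor": { "type": "enabled", "model": "claude-opus-5-5" },
  "subagents": {
    "type": "enabled",
    "inline_agents": { "type": "enabled" },
    "predefined_agents": []
  },
  "workflows": { "type": "disabled" }
}
JSON
)

echo "$MULTIAGENT_FIXTURE"
```

Each member is a union tagged by `type`, so check `type` before reading fields such as `model` or `predefined_agents`, which appear only on the `enabled` variants.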

## Example (Claude Platform on AWS)

```bash
# curl signs the request with AWS Signature Version 4.
curl "https://aws-external-anthropic.$AWS_REGION.api.aws/v1/sessions/$SESSION_ID/archive" \
    -X POST \
    -H 'anthropic-version: 2026-10-21' \
    -H 'anthropic-beta: managed-agents-2026-04-01' \
    --aws-sigv4 "aws:amz:$AWS_REGION:aws-external-anthropic" \
    --user "$AWS_ACCESS_KEY_ID:$AWS_SECRET_ACCESS_KEY" \
    -H "x-amz-security-token: $AWS_SESSION_TOKEN" \
    -H "anthropic-workspace-id: $ANTHROPIC_AWS_WORKSPACE_ID"
```
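
AWS issues a session token only with temporary credentials. This sketch adds the `x-amz-security-token` header only when `AWS_SESSION_TOKEN` is set. The function name is hypothetical. The `--aws-sigv4` option requires curl 7.75.0 or later.

```bash
# Hypothetical wrapper around the AWS archive request.
archive_session_aws() {
  local session_id=$1
  local args=(
    -X POST
    -H 'anthropic-version: 2026-10-21'
    -H 'anthropic-beta: managed-agents-2026-04-01'
    --aws-sigv4 "aws:amz:$AWS_REGION:aws-external-anthropic"
    --user "$AWS_ACCESS_KEY_ID:$AWS_SECRET_ACCESS_KEY"
    -H "anthropic-workspace-id: $ANTHROPIC_AWS_WORKSPACE_ID"
  )
  # Send the token header when a session token is set.
  if [[ -n ${AWS_SESSION_TOKEN:-} ]]; then
    args+=(-H "x-amz-security-token: $AWS_SESSION_TOKEN")
  fi
  curl "https://aws-external-anthropic.$AWS_REGION.api.aws/v1/sessions/$session_id/archive" \
    "${args[@]}"
}
```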

## Example (Google Cloud, Anthropic managed)

```bash
# Authenticates with an access token from Application Default Credentials.
curl "https://claude.googleapis.com/v1/projects/$ANTHROPIC_GOOGLE_CLOUD_PROJECT/locations/global/workspaces/$ANTHROPIC_GOOGLE_CLOUD_WORKSPACE_ID/invoke/v1/sessions/$SESSION_ID/archive" \
    -X POST \
    -H 'Content-Length: 0' \
    -H 'anthropic-version: 2026-10-21' \
    -H 'anthropic-beta: managed-agents-2026-04-01' \
    -H "Authorization: Bearer $(gcloud auth application-default print-access-token)"
```
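
All three examples end in the same path, `/v1/sessions/{session_id}/archive`, and differ in the base URL and authentication headers. This minimal sketch builds only the URL; the function name and the platform labels are hypothetical.

```bash
# Hypothetical helper: build the archive URL for a platform.
# Assumption: the labels "anthropic", "aws", and "gcp" are illustrative.
archive_url() {
  local platform=$1 session_id=$2 base
  case $platform in
    anthropic)
      base="https://api.anthropic.com"
      ;;
    aws)
      base="https://aws-external-anthropic.$AWS_REGION.api.aws"
      ;;
    gcp)
      base="https://claude.googleapis.com/v1/projects/$ANTHROPIC_GOOGLE_CLOUD_PROJECT"
      base+="/locations/global/workspaces/$ANTHROPIC_GOOGLE_CLOUD_WORKSPACE_ID/invoke"
      ;;
    *)
      echo "unknown platform: $platform" >&2
      return 1
      ;;
  esac
  echo "$base/v1/sessions/$session_id/archive"
}

archive_url anthropic sesn_011CZkZAtmR3yMPDzynEDxu7
```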