---
title: Archive Session Thread (Amazon Bedrock)
url: https://platform.claude.com/docs/en/api/beta/bedrock/sessions/threads/archive
---

# Archive Session Thread (Amazon Bedrock)

**POST** `/anthropic/v1/sessions/{session_id}/threads/{thread_id}/archive`

Archives a thread within a session and returns the thread object.

## Path parameters

- `session_id: string`

  Unique identifier of the session the thread belongs to.

- `thread_id: string`

  Unique identifier of the thread to archive.
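
Both parameters are substituted into the path template above. A minimal sketch in Python, assuming the identifiers should be percent-encoded like any other path segment; `archive_path` is a hypothetical helper name, not part of an SDK.

```python
from urllib.parse import quote


def archive_path(session_id: str, thread_id: str) -> str:
    """Hypothetical helper: fill the endpoint's path template."""
    # Assumption: identifiers are percent-encoded. safe="" also escapes "/",
    # so each identifier stays inside a single path segment.
    session = quote(session_id, safe="")
    thread = quote(thread_id, safe="")
    return f"/anthropic/v1/sessions/{session}/threads/{thread}/archive"
```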

## Headers

- `"anthropic-version": optional string`

  The version of the Claude API you want to use.

  See [versioning and version history](https://platform.claude.com/docs/en/api/versioning?sdk=http) for details.

- `"anthropic-beta": optional array of AnthropicBeta`

  This endpoint is in beta, so although the header is typed as optional, requests must include `managed-agents-2026-04-01` in it.

  - `string`

  - `"computer-use-2024-10-22"`

  - `"computer-use-2025-01-24"`

  - `"output-128k-2025-02-19"`

  - `"mcp-client-2025-04-04"`

  - `"mcp-client-2025-11-20"`

  - `"dev-full-thinking-2025-05-14"`

  - `"interleaved-thinking-2025-05-14"`

  - `"code-execution-2025-05-22"`

  - `"context-1m-2025-08-07"`

  - `"context-management-2025-06-27"`

  - `"model-context-window-exceeded-2025-08-26"`

  - `"fast-mode-2026-02-01"`

  - `"output-300k-2026-03-24"`

  - `"user-profiles-2026-03-24"`

  - `"user-profiles-2026-08-18"`

  - `"user-profiles-2026-09-04"`

  - `"advisor-tool-2026-03-01"`

  - `"managed-agents-2026-04-01"`

  - `"dreaming-2026-04-21"`

  - `"thinking-token-count-2026-05-13"`

  - `"server-side-fallback-2026-06-01"`

  - `"server-side-fallback-2026-07-01"`

  - `"fallback-credit-2026-06-01"`

  - `"fallback-credit-2026-07-01"`

  - `"agent-memory-2026-07-22"`

  - `"mid-conversation-tool-changes-2026-07-01"`

  - `"compact-2026-01-12"`

  - `"computer-use-2025-11-24"`

  - `"mcp-tunnels-2026-06-22"`

  - `"structured-outputs-2025-11-13"`

  - `"task-budgets-2026-03-13"`

  - `"thinking-display-updates-2026-08-18"`

  - `"mid-conversation-output-config-2026-07-01"`

  - `"thinking-binding-controls-2026-08-01"`

  - `"mid-conversation-system-clear-at-2026-08-21"`

  - `"compact-2026-09-04"`

  - `"inline-tools-2026-09-15"`

  - `"mcp-client-2026-09-15"`

  - `"ce-plugins-2026-09-01"`

  - `"spend-limit-reads-2026-09-26"`

  - `"telemetry-destinations-2026-08-11"`

  - `"webhooks-2026-10-07"`

  - `"admin-user-sign-out-2026-10-08"`

  - `"message-threads-2026-08-12"`

  - `"analytics-usage-cost-2026-08-24"`

  - `"experimental-claude-tag-2026-10-21"`

  - `"admin-ip-allowlist-2026-10-22"`

  - `"ce-claude-code-managed-settings-2026-10-06"`

  - `"ce-connectors-2026-09-16"`

  - `"ce-project-tags-2026-10-09"`

  - `"efs-2026-10-01"`

  - `"google-managed-data-controls-2026-09-01"`

  - `"mcp-client-2026-11-21"`

  - `"platform-efs-attestation-2026-11-05"`

  - `"resumption-2026-10-08"`

  - `"thinking-display-titles-2026-12-01"`

  - `"user-profiles-billing-2026-10-01"`
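
The headers above can be combined with the endpoint path into a request. A minimal sketch that builds, but does not send, the `POST`. It assumes multiple beta values are sent as one comma-separated header and that the request has no body. The example request on this page uses the base URL `https://bedrock.$AWS_REGION.amazonaws.com` and signs the request with AWS SigV4. Here `base_url` is left to the caller and no credentials are attached; `build_archive_request` is a hypothetical helper name.

```python
from typing import Iterable, Optional
from urllib.parse import quote
from urllib.request import Request

REQUIRED_BETA = "managed-agents-2026-04-01"


def build_archive_request(
    base_url: str,  # https://bedrock.$AWS_REGION.amazonaws.com
    session_id: str,
    thread_id: str,
    api_version: Optional[str] = None,
    extra_betas: Iterable[str] = (),
) -> Request:
    """Hypothetical helper: build the archive request without sending it."""
    # Put the required beta first and drop duplicates while keeping order.
    betas = list(dict.fromkeys([REQUIRED_BETA, *extra_betas]))
    # Assumption: an array header is serialized as a comma-separated list.
    headers = {"anthropic-beta": ",".join(betas)}
    if api_version is not None:
        headers["anthropic-version"] = api_version

    session = quote(session_id, safe="")
    thread = quote(thread_id, safe="")
    path = f"/anthropic/v1/sessions/{session}/threads/{thread}/archive"
    # Assumption: no request body. Authentication must be added separately.
    return Request(base_url.rstrip("/") + path, headers=headers, method="POST")
```

Adding the required beta value inside the helper keeps callers from dropping it when they opt into other betas.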

## Returns

- `BetaManagedAgentsBedrockSessionThread object`

  An execution thread within a `session` on Amazon Bedrock. Each session has one primary thread plus zero or more child threads.

  - `type: "session_thread"`

  - `id: string`

    Unique identifier for this thread.

    pattern: ^sthr_(local_)?01[1-9A-HJ-NP-Za-km-z]{22}$

  - `agent: BetaManagedAgentsBedrockSessionThreadAgentEntry`

    Resolved agent definition for this thread. Snapshot of the agent at thread creation time.

    - `BetaManagedAgentsBedrockSessionThreadAgent object`

      Resolved `agent` definition for a single `session_thread` on Amazon Bedrock. Snapshot of the agent at thread creation time. The multiagent roster is not repeated here; read it from the session's `agent`.

      - `type: "agent"`

      - `id: string`

        Unique identifier of the agent.

      - `description: string or null`

        Description of what the agent does. Null if unset.

      - `mcp_servers: array of BetaManagedAgentsGatewayMCPServer`

        MCP servers the agent connects to.

        - `BetaManagedAgentsAWSAgentCoreGatewayMCPServer object`

          MCP server connection through an Amazon Bedrock AgentCore gateway, as returned in API responses.

          - `type: "aws_agentcore_gateway"`

          - `gateway_arn: string`

            ARN of the gateway.

          - `name: string`

            Unique name of this server, referenced by `mcp_toolset` configurations.

      - `model: BetaManagedAgentsModelConfig`

        Model the agent uses.

        - `id: BetaManagedAgentsModel`

          The model that powers the agent.

          See [models](https://docs.anthropic.com/en/docs/models-overview) for additional details and options.

          - `"claude-opus-5-6"`

            Powerful intelligence for coding, knowledge work, and long-running agents

          - `"claude-sonnet-5-6"`

            Efficient model for coding and agents

          - `"claude-fable-5-2"`

            Built for the most ambitious work in coding, enterprise workflows, and the sciences

          - `"claude-haiku-5-5"`

            Fastest model for high-volume, real-time tasks

          - `"claude-sonnet-5-5"`

            Efficient model for coding and agents

          - `"claude-opus-5-5"`

            Powerful intelligence for coding, knowledge work, and long-running agents

          - `"claude-fable-5-1"`

            Frontier intelligence for ambitious tasks across coding, scientific discovery, and enterprise workflows

          - `"claude-sonnet-5"`

            Efficient model for coding and agents

          - `"claude-fable-5"`

            Next generation of intelligence for the hardest knowledge work and coding problems

          - `"claude-opus-5"`

            Powerful intelligence for long-running agents and coding

          - `"claude-opus-4-8"`

            Powerful intelligence for long-running agents and coding

          - `"claude-opus-4-7"`

            Powerful intelligence for long-running agents and coding

          - `"claude-opus-4-6"`

            Powerful intelligence for long-running agents and coding

          - `"claude-sonnet-4-6"`

            Best combination of speed and intelligence

          - `"claude-haiku-4-5"`

          - `"claude-haiku-4-5-20251001"`

          - `"claude-opus-4-5"`

            **Deprecated**: Will reach end-of-life on January 22, 2027. Please migrate to `claude-opus-5-5`. Visit https://docs.anthropic.com/en/docs/resources/model-deprecations for more information.

            Powerful intelligence for long-running agents and coding

          - `"claude-opus-4-5-20251101"`

            **Deprecated**: Will reach end-of-life on January 22, 2027. Please migrate to `claude-opus-5-5`. Visit https://docs.anthropic.com/en/docs/resources/model-deprecations for more information.

            Powerful intelligence for long-running agents and coding

          - `string`

        - `effort: optional BetaManagedAgentsEffortLow or BetaManagedAgentsEffortMedium or BetaManagedAgentsEffortHigh or 2 more`

          How hard Claude works on each inference call. One of `low`, `medium`, `high`, `xhigh`, or `max`. Always present; when not supplied, it is resolved to the per-model default at save time.

          - `BetaManagedAgentsEffortLow object`

            Low effort. Favors latency over reasoning depth.

            - `type: "low"`

          - `BetaManagedAgentsEffortMedium object`

            Medium effort. Balances latency and reasoning depth.

            - `type: "medium"`

          - `BetaManagedAgentsEffortHigh object`

            High effort. Favors reasoning depth.

            - `type: "high"`

          - `BetaManagedAgentsEffortXHigh object`

            Extra-high effort. Not all models accept this level.

            - `type: "xhigh"`

          - `BetaManagedAgentsEffortMax object`

            Maximum effort. Favors reasoning depth over latency.

            - `type: "max"`

        - `inference_geo: optional string`

          Geographic region for model inference. When unset, requests fall through to the workspace's `default_inference_geo`.

        - `speed: optional "standard" or "fast"`

          Inference speed mode. `fast` provides significantly faster output token generation at premium pricing. Defaults to `standard`. Not all models support `fast`; invalid combinations are rejected at create time.

          - `"standard"`

          - `"fast"`

      - `name: string`

        Human-readable name of the agent.

      - `skills: array of BetaManagedAgentsSandboxSkill`

        Folders of skills available to the agent, with `{session_id}` filled in.

        - `BetaManagedAgentsSandboxPathSkill object`

          A folder in the session's sandbox that contains skills, as returned in API responses.

          - `type: "sandbox_path"`

          - `path: string`

            Absolute path of the folder.

        - `BetaManagedAgentsS3MountSkill object`

          An S3 folder that contains skills, as returned in API responses.

          - `type: "s3_mount"`

          - `mount_path: string`

            Where the folder is mounted in the sandbox.

          - `region: string`

            AWS Region of the bucket.

          - `s3_uri: string`

            The S3 folder, with exactly one trailing `/`. `{session_id}` is returned as written.

      - `system: string or null`

        System prompt. Null if unset.

      - `tools: array of BetaManagedAgentsBedrockAgentTool`

        Tool configurations available to the agent.

        - `BetaManagedAgentsAgentToolset20260401 object`

          - `type: "agent_toolset_20260401"`

          - `configs: array of BetaManagedAgentsAgentToolConfig`

            - `BetaManagedAgentsBashToolConfig object`

              Configuration for the bash tool.

              - `type: "bash"`

              - `enabled: boolean`

              - `name: "bash"`

              - `permission_policy: BetaManagedAgentsAlwaysAllowPolicy or BetaManagedAgentsAlwaysAskPolicy or BetaManagedAgentsAutoPolicy`

                Permission policy for tool execution.

                - `BetaManagedAgentsAlwaysAllowPolicy object`

                  Tool calls are automatically approved without user confirmation.

                  - `type: "always_allow"`

                - `BetaManagedAgentsAlwaysAskPolicy object`

                  Tool calls require user confirmation before execution.

                  - `type: "always_ask"`

                - `BetaManagedAgentsAutoPolicy object`

                  The server decides each tool call individually, judging from the tool, its input, and the session content so far whether the call is safe to execute or high-risk. Calls judged safe evaluate to allow; calls judged high-risk evaluate to deny. A call the server cannot reach a judgment on evaluates to ask or, for some causes (for example, when the organization is out of credits or has reached a spend limit), to deny.

                  - `type: "auto"`

            - `BetaManagedAgentsEditToolConfig object`

              Configuration for the edit tool.

              - `type: "edit"`

              - `enabled: boolean`

              - `name: "edit"`

              - `permission_policy: BetaManagedAgentsAlwaysAllowPolicy or BetaManagedAgentsAlwaysAskPolicy or BetaManagedAgentsAutoPolicy`

                Permission policy for tool execution.

                - `BetaManagedAgentsAlwaysAllowPolicy object`

                  Tool calls are automatically approved without user confirmation.

                - `BetaManagedAgentsAlwaysAskPolicy object`

                  Tool calls require user confirmation before execution.

                - `BetaManagedAgentsAutoPolicy object`

                  The server decides each tool call individually, judging from the tool, its input, and the session content so far whether the call is safe to execute or high-risk. Calls judged safe evaluate to allow; calls judged high-risk evaluate to deny. A call the server cannot reach a judgment on evaluates to ask or, for some causes (for example, when the organization is out of credits or has reached a spend limit), to deny.

            - `BetaManagedAgentsReadToolConfig object`

              Configuration for the read tool.

              - `type: "read"`

              - `enabled: boolean`

              - `name: "read"`

              - `permission_policy: BetaManagedAgentsAlwaysAllowPolicy or BetaManagedAgentsAlwaysAskPolicy or BetaManagedAgentsAutoPolicy`

                Permission policy for tool execution.

                - `BetaManagedAgentsAlwaysAllowPolicy object`

                  Tool calls are automatically approved without user confirmation.

                - `BetaManagedAgentsAlwaysAskPolicy object`

                  Tool calls require user confirmation before execution.

                - `BetaManagedAgentsAutoPolicy object`

                  The server decides each tool call individually, judging from the tool, its input, and the session content so far whether the call is safe to execute or high-risk. Calls judged safe evaluate to allow; calls judged high-risk evaluate to deny. A call the server cannot reach a judgment on evaluates to ask or, for some causes (for example, when the organization is out of credits or has reached a spend limit), to deny.

            - `BetaManagedAgentsWriteToolConfig object`

              Configuration for the write tool.

              - `type: "write"`

              - `enabled: boolean`

              - `name: "write"`

              - `permission_policy: BetaManagedAgentsAlwaysAllowPolicy or BetaManagedAgentsAlwaysAskPolicy or BetaManagedAgentsAutoPolicy`

                Permission policy for tool execution.

                - `BetaManagedAgentsAlwaysAllowPolicy object`

                  Tool calls are automatically approved without user confirmation.

                - `BetaManagedAgentsAlwaysAskPolicy object`

                  Tool calls require user confirmation before execution.

                - `BetaManagedAgentsAutoPolicy object`

                  The server decides each tool call individually, judging from the tool, its input, and the session content so far whether the call is safe to execute or high-risk. Calls judged safe evaluate to allow; calls judged high-risk evaluate to deny. A call the server cannot reach a judgment on evaluates to ask or, for some causes (for example, when the organization is out of credits or has reached a spend limit), to deny.

            - `BetaManagedAgentsGlobToolConfig object`

              Configuration for the glob tool.

              - `type: "glob"`

              - `enabled: boolean`

              - `name: "glob"`

              - `permission_policy: BetaManagedAgentsAlwaysAllowPolicy or BetaManagedAgentsAlwaysAskPolicy or BetaManagedAgentsAutoPolicy`

                Permission policy for tool execution.

                - `BetaManagedAgentsAlwaysAllowPolicy object`

                  Tool calls are automatically approved without user confirmation.

                - `BetaManagedAgentsAlwaysAskPolicy object`

                  Tool calls require user confirmation before execution.

                - `BetaManagedAgentsAutoPolicy object`

                  The server decides each tool call individually, judging from the tool, its input, and the session content so far whether the call is safe to execute or high-risk. Calls judged safe evaluate to allow; calls judged high-risk evaluate to deny. A call the server cannot reach a judgment on evaluates to ask or, for some causes (for example, when the organization is out of credits or has reached a spend limit), to deny.

            - `BetaManagedAgentsGrepToolConfig object`

              Configuration for the grep tool.

              - `type: "grep"`

              - `enabled: boolean`

              - `name: "grep"`

              - `permission_policy: BetaManagedAgentsAlwaysAllowPolicy or BetaManagedAgentsAlwaysAskPolicy or BetaManagedAgentsAutoPolicy`

                Permission policy for tool execution.

                - `BetaManagedAgentsAlwaysAllowPolicy object`

                  Tool calls are automatically approved without user confirmation.

                - `BetaManagedAgentsAlwaysAskPolicy object`

                  Tool calls require user confirmation before execution.

                - `BetaManagedAgentsAutoPolicy object`

                  The server decides each tool call individually, judging from the tool, its input, and the session content so far whether the call is safe to execute or high-risk. Calls judged safe evaluate to allow; calls judged high-risk evaluate to deny. A call the server cannot reach a judgment on evaluates to ask or, for some causes (for example, when the organization is out of credits or has reached a spend limit), to deny.

            - `BetaManagedAgentsWebFetchToolConfig object`

              Configuration for the `web_fetch` tool.

              - `type: "web_fetch"`

              - `enabled: boolean`

              - `name: "web_fetch"`

              - `permission_policy: BetaManagedAgentsAlwaysAllowPolicy or BetaManagedAgentsAlwaysAskPolicy or BetaManagedAgentsAutoPolicy`

                Permission policy for tool execution.

                - `BetaManagedAgentsAlwaysAllowPolicy object`

                  Tool calls are automatically approved without user confirmation.

                - `BetaManagedAgentsAlwaysAskPolicy object`

                  Tool calls require user confirmation before execution.

                - `BetaManagedAgentsAutoPolicy object`

                  The server decides each tool call individually, judging from the tool, its input, and the session content so far whether the call is safe to execute or high-risk. Calls judged safe evaluate to allow; calls judged high-risk evaluate to deny. A call the server cannot reach a judgment on evaluates to ask or, for some causes (for example, when the organization is out of credits or has reached a spend limit), to deny.

              - `url_sources: BetaManagedAgentsWebFetchURLSources or null`

                Which sources contribute URLs the tool may fetch, always in the object form. Null when not set, which allows every source.

                - `client_tool_results: BetaManagedAgentsWebFetchURLSourceToolFilter or null`

                  Which custom tools' results contribute URLs that may be fetched. Null when not set, which allows every custom tool's results.

                  - `BetaManagedAgentsWebFetchURLSourceAll object`

                    Every URL from this source may be fetched. This is the default.

                    - `type: "all"`

                  - `BetaManagedAgentsWebFetchURLSourceNone object`

                    This source contributes no URLs that may be fetched.

                    - `type: "none"`

                  - `BetaManagedAgentsWebFetchURLSourceOnly object`

                    Only the named tools' results contribute URLs that may be fetched.

                    - `type: "only"`

                    - `tools: array of BetaManagedAgentsWebFetchURLSourceToolReference`

                      The tools whose results contribute. Between 1 and 128 entries, each with a different name. An empty list is rejected; use `none` to exclude every tool's results.

                      - `type: "tool_reference"`

                        Must be "tool_reference".

                      - `name: string`

                        Name of the tool. Matching is exact and case-sensitive.

                        minLength: 1, maxLength: 128

                  - `BetaManagedAgentsWebFetchURLSourceExcept object`

                    Every tool's results contribute URLs that may be fetched, except the named tools' results.

                    - `type: "except"`

                    - `tools: array of BetaManagedAgentsWebFetchURLSourceToolReference`

                      The tools whose results do not contribute. Between 1 and 128 entries, each with a different name. An empty list is rejected; use `all` to include every tool's results.

                      - `type: "tool_reference"`

                        Must be "tool_reference".

                      - `name: string`

                        Name of the tool. Matching is exact and case-sensitive.

                        minLength: 1, maxLength: 128

                - `server_tool_results: BetaManagedAgentsWebFetchURLSourceToolFilter or null`

                  Which of the `web_search` and `web_fetch` tools' results contribute URLs that may be fetched. Null when not set, which allows both.

                - `user_input: BetaManagedAgentsWebFetchURLSourceUserInput or null`

                  Whether URLs in the text of user messages may be fetched. Null when not set, which allows them.

                  - `BetaManagedAgentsWebFetchURLSourceAll object`

                    Every URL from this source may be fetched. This is the default.

                  - `BetaManagedAgentsWebFetchURLSourceNone object`

                    This source contributes no URLs that may be fetched.

              - `allowed_domains: optional array of string`

              - `blocked_domains: optional array of string`

              - `max_content_tokens: optional number or null`

                format: int32

            - `BetaManagedAgentsWebSearchToolConfig object`

              Configuration for the `web_search` tool.

              - `type: "web_search"`

              - `enabled: boolean`

              - `name: "web_search"`

              - `permission_policy: BetaManagedAgentsAlwaysAllowPolicy or BetaManagedAgentsAlwaysAskPolicy or BetaManagedAgentsAutoPolicy`

                Permission policy for tool execution.

                - `BetaManagedAgentsAlwaysAllowPolicy object`

                  Tool calls are automatically approved without user confirmation.

                - `BetaManagedAgentsAlwaysAskPolicy object`

                  Tool calls require user confirmation before execution.

                - `BetaManagedAgentsAutoPolicy object`

                  The server decides each tool call individually, judging from the tool, its input, and the session content so far whether the call is safe to execute or high-risk. Calls judged safe evaluate to allow; calls judged high-risk evaluate to deny. A call the server cannot reach a judgment on evaluates to ask or, for some causes (for example, when the organization is out of credits or has reached a spend limit), to deny.

              - `allowed_domains: optional array of string`

              - `blocked_domains: optional array of string`

              - `user_location: optional BetaManagedAgentsUserLocation or null`

                Approximate user location for search result localization.

                - `type: "approximate"`

                  Location precision. Only "approximate" is supported.

                - `city: optional string or null`

                  City name.

                  minLength: 1, maxLength: 255

                - `country: optional string or null`

                  Two-letter ISO 3166-1 country code, uppercase.

                  pattern: ^[A-Z]{2}$

                - `region: optional string or null`

                  Region or state name.

                  minLength: 1, maxLength: 255

                - `timezone: optional string or null`

                  IANA timezone identifier, e.g. "America/Los_Angeles".

                  minLength: 1, maxLength: 255

          - `default_config: BetaManagedAgentsAgentToolsetDefaultConfig`

            Resolved default configuration for agent tools.

            - `enabled: boolean`

            - `permission_policy: BetaManagedAgentsAlwaysAllowPolicy or BetaManagedAgentsAlwaysAskPolicy or BetaManagedAgentsAutoPolicy`

              Permission policy for tool execution.

              - `BetaManagedAgentsAlwaysAllowPolicy object`

                Tool calls are automatically approved without user confirmation.

              - `BetaManagedAgentsAlwaysAskPolicy object`

                Tool calls require user confirmation before execution.

              - `BetaManagedAgentsAutoPolicy object`

                The server decides each tool call individually, judging from the tool, its input, and the session content so far whether the call is safe to execute or high-risk. Calls judged safe evaluate to allow; calls judged high-risk evaluate to deny. A call the server cannot reach a judgment on evaluates to ask or, for some causes (for example, when the organization is out of credits or has reached a spend limit), to deny.

        - `BetaManagedAgentsMCPToolset object`

          - `type: "mcp_toolset"`

          - `configs: array of BetaManagedAgentsMCPToolConfig`

            - `enabled: boolean`

            - `name: string`

            - `permission_policy: BetaManagedAgentsAlwaysAllowPolicy or BetaManagedAgentsAlwaysAskPolicy or BetaManagedAgentsAutoPolicy`

              Permission policy for tool execution.

              - `BetaManagedAgentsAlwaysAllowPolicy object`

                Tool calls are automatically approved without user confirmation.

              - `BetaManagedAgentsAlwaysAskPolicy object`

                Tool calls require user confirmation before execution.

              - `BetaManagedAgentsAutoPolicy object`

                The server decides each tool call individually, judging from the tool, its input, and the session content so far whether the call is safe to execute or high-risk. Calls judged safe evaluate to allow; calls judged high-risk evaluate to deny. A call the server cannot reach a judgment on evaluates to ask or, for some causes (for example, when the organization is out of credits or has reached a spend limit), to deny.

          - `default_config: BetaManagedAgentsMCPToolsetDefaultConfig`

            Resolved default configuration for all tools from an MCP server.

            - `enabled: boolean`

            - `permission_policy: BetaManagedAgentsAlwaysAllowPolicy or BetaManagedAgentsAlwaysAskPolicy or BetaManagedAgentsAutoPolicy`

              Permission policy for tool execution.

              - `BetaManagedAgentsAlwaysAllowPolicy object`

                Tool calls are automatically approved without user confirmation.

              - `BetaManagedAgentsAlwaysAskPolicy object`

                Tool calls require user confirmation before execution.

              - `BetaManagedAgentsAutoPolicy object`

                The server decides each tool call individually, judging from the tool, its input, and the session content so far whether the call is safe to execute or high-risk. Calls judged safe evaluate to allow; calls judged high-risk evaluate to deny. A call the server cannot reach a judgment on evaluates to ask or, for some causes (for example, when the organization is out of credits or has reached a spend limit), to deny.

          - `mcp_server_name: string`

        - `BetaManagedAgentsCustomTool object`

          A custom tool as returned in API responses.

          - `type: "custom"`

          - `description: string`

          - `input_schema: BetaManagedAgentsCustomToolInputSchema`

            JSON Schema for custom tool input parameters.

            - `type: "object"`

            - `properties: optional map[unknown] or null`

            - `required: optional array of string or null`

          - `name: string`

          - `permission_policy: optional BetaManagedAgentsAlwaysAllowPolicy or BetaManagedAgentsAlwaysAskPolicy or BetaManagedAgentsAutoPolicy`

            Permission policy for this tool. May be absent when none was set, which means `always_allow`.

            - `BetaManagedAgentsAlwaysAllowPolicy object`

              Tool calls are automatically approved without user confirmation.

            - `BetaManagedAgentsAlwaysAskPolicy object`

              Tool calls require user confirmation before execution.

            - `BetaManagedAgentsAutoPolicy object`

              The server decides each tool call individually, judging from the tool, its input, and the session content so far whether the call is safe to execute or high-risk. Calls judged safe evaluate to allow; calls judged high-risk evaluate to deny. A call the server cannot reach a judgment on evaluates to ask or, for some causes (for example, when the organization is out of credits or has reached a spend limit), to deny.

        - `BetaManagedAgentsMemoryToolset20261030 object`

          The memory toolset of an agent, with every default filled in.

          - `type: "memory_toolset_20261030"`

          - `configs: array of BetaManagedAgentsMemoryToolConfig`

            The entries sent in the request, in the order they were sent. Empty if the request sent none.

            - `type: BetaManagedAgentsMemoryToolName`

              The same value as `name`.

              - `"memory_list"`

              - `"memory_read"`

              - `"memory_search"`

              - `"memory_write"`

              - `"memory_str_replace"`

              - `"memory_append"`

              - `"memory_delete"`

            - `enabled: boolean`

            - `name: BetaManagedAgentsMemoryToolName`

              Memory tool identifier. `memory_list`, `memory_read`, and `memory_search` are read tools; `memory_write`, `memory_str_replace`, `memory_append`, and `memory_delete` are write tools.

            - `permission_policy: BetaManagedAgentsAlwaysAllowPolicy or BetaManagedAgentsAlwaysAskPolicy or BetaManagedAgentsAutoPolicy`

              Permission policy for tool execution.

              - `BetaManagedAgentsAlwaysAllowPolicy object`

                Tool calls are automatically approved without user confirmation.

              - `BetaManagedAgentsAlwaysAskPolicy object`

                Tool calls require user confirmation before execution.

              - `BetaManagedAgentsAutoPolicy object`

                The server decides each tool call individually, judging from the tool, its input, and the session content so far whether the call is safe to execute or high-risk. Calls judged safe evaluate to allow; calls judged high-risk evaluate to deny. A call the server cannot reach a judgment on evaluates to ask or, for some causes (for example, when the organization is out of credits or has reached a spend limit), to deny.

          - `default_config: BetaManagedAgentsAgentToolsetDefaultConfig`

            Resolved default configuration for agent tools.

      - `version: number`

        Version of the agent the snapshot was taken from.

        format: int32

  - `archived_at: string or null`

    When the thread was archived. Null if not archived.

    format: date-time

  - `created_at: string`

    When the thread was created.

    format: date-time

  - `parent_thread_id: string or null`

    Parent thread that spawned this thread. Null for the primary thread.

    pattern: ^sthr_(local_)?01[1-9A-HJ-NP-Za-km-z]{22}$

  - `session_id: string`

    The session this thread belongs to.

  - `stats: BetaManagedAgentsSessionThreadStats or null`

    Timing statistics for this thread. Null until the thread first runs.

    - `active_seconds: optional number`

      Cumulative time in seconds the thread spent actively running. Excludes idle time.

      format: double

    - `duration_seconds: optional number`

      Elapsed time in seconds since thread creation. For archived threads, frozen at the final update.

      format: double

    - `startup_seconds: optional number`

      Time in seconds for the thread to begin running. Zero for child threads, which start immediately.

      format: double

  - `status: BetaManagedAgentsSessionThreadStatus`

    Current execution status of the thread.

    - `"running"`

    - `"idle"`

    - `"rescheduling"`

    - `"terminated"`

  - `updated_at: string`

    When the thread was last updated.

    format: date-time

  - `usage: BetaManagedAgentsSessionThreadUsage or null`

    Cumulative usage for this thread: tokens, active time, list cost, and server tool requests. Null until the thread first runs.

    - `active_seconds: optional number`

      Cumulative time in seconds this thread spent in the `running` status. Equal to `stats.active_seconds`; repeated here so that a thread's usage includes every quantity its cost is priced on.

      format: double

    - `cache_creation: optional BetaManagedAgentsCacheCreationUsage`

      Tokens used to create prompt cache entries, broken down by cache TTL.

      - `ephemeral_1h_input_tokens: optional number`

        Tokens used to create 1-hour ephemeral cache entries.

        format: int64

      - `ephemeral_5m_input_tokens: optional number`

        Tokens used to create 5-minute ephemeral cache entries.

        format: int64

    - `cache_read_input_tokens: optional number`

      Total tokens read from the prompt cache.

      format: int64

    - `input_tokens: optional number`

      Total input tokens consumed across all turns.

      format: int64

    - `list_cost: optional BetaMonetaryAmount or null`

      Cumulative list cost of this thread across all turns, priced at public list rates. Absent until cost tracking is available for the thread. Per-thread costs do not sum exactly to the session's aggregate `usage.list_cost`, because each figure is rounded to the nearest cent independently and the session figure also includes session runtime. The session figure is authoritative, and budgets are enforced against it.

      - `amount: string`

        Amount in minor units of the currency, as an integer decimal string with no leading zeros: "2500" is $25.00 and "50" is fifty cents. The value is a string rather than a number so that floating-point rounding is never applied.

        maxLength: 19, pattern: ^(0|[1-9]\d*)$

      - `currency: BetaCurrency`

        Uppercase ISO 4217 currency code. `USD` is currently the only supported currency; the accepted set is closed and grows only when a new currency is priced.

    - `output_tokens: optional number`

      Total output tokens generated across all turns.

      format: int64

    - `server_tool_use: optional BetaManagedAgentsServerToolUsage or null`

      Cumulative server-executed tool usage across all turns of this thread. Absent until server-tool tracking is available for the thread.

      - `web_fetch_requests: optional number`

        Number of server-executed web fetch requests.

        format: int32

      - `web_search_requests: optional number`

        Number of server-executed web search requests.

        format: int32
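
Because `list_cost.amount` is an integer string in minor units, it can be displayed without any numeric conversion. The following is a minimal sketch, assuming the currency is `USD` (two minor-unit digits); `format_usd` is a hypothetical helper name, not part of the API.

```bash
# Hypothetical helper: render a list_cost.amount string as dollars.
# Assumption: the currency is USD, so the last two digits are cents.
format_usd() {
  local amount="$1"

  # Enforce the documented pattern: digits only, no leading zeros.
  case $amount in
    0) ;;
    '' | 0* | *[!0-9]*)
      echo "invalid amount: $amount" >&2
      return 1
      ;;
  esac

  # Enforce the documented maxLength of 19.
  if [ "${#amount}" -gt 19 ]; then
    echo "amount too long: $amount" >&2
    return 1
  fi

  # Left-pad to three digits so there is always a whole-dollar part.
  while [ "${#amount}" -lt 3 ]; do
    amount="0$amount"
  done

  local whole="${amount%??}"        # everything except the last two digits
  local cents="${amount#"$whole"}"  # the last two digits
  printf '$%s.%s\n' "$whole" "$cents"
}

format_usd 2500  # prints $25.00
format_usd 50    # prints $0.50
```

Splitting the string avoids both floating-point rounding and integer overflow, since a 19-digit value can exceed the signed 64-bit range. Adding up per-thread amounts is not a substitute for the session figure: as a made-up illustration, two threads that each cost 0.4 cents both round to "0", while their combined 0.8 cents rounds to "1".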

## Example

```bash
# --aws-sigv4 requires curl 7.75.0 or later.
curl "https://bedrock.$AWS_REGION.amazonaws.com/anthropic/v1/sessions/$SESSION_ID/threads/$THREAD_ID/archive" \
    -X POST \
    -H 'anthropic-version: 2026-10-21' \
    -H 'anthropic-beta: managed-agents-2026-04-01' \
    --aws-sigv4 "aws:amz:$AWS_REGION:bedrock" \
    --user "$AWS_ACCESS_KEY_ID:$AWS_SECRET_ACCESS_KEY" \
    -H "x-amz-security-token: $AWS_SESSION_TOKEN"
```
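
In a script, it may help to reject malformed thread IDs before signing a request. The sketch below wraps the same curl call under two assumptions: that the `thread_id` path parameter follows the pattern documented for `parent_thread_id`, and that the security token header is needed only when `AWS_SESSION_TOKEN` is set. `is_thread_id` and `archive_thread` are hypothetical names.

```bash
# Hypothetical helper: test an ID against the parent_thread_id pattern.
# Assumption: thread_id path parameters use the same format.
is_thread_id() {
  # LC_ALL=C keeps the character ranges ASCII-only.
  printf '%s\n' "$1" |
    LC_ALL=C grep -Eq '^sthr_(local_)?01[1-9A-HJ-NP-Za-km-z]{22}$'
}

# Hypothetical wrapper: archive_thread SESSION_ID THREAD_ID
archive_thread() {
  local session_id="$1"
  local thread_id="$2"

  if ! is_thread_id "$thread_id"; then
    echo "malformed thread id: $thread_id" >&2
    return 2
  fi

  # --fail makes curl exit nonzero on HTTP status 400 or above.
  # Assumption: the token header is only needed with temporary credentials,
  # so it is added only when AWS_SESSION_TOKEN is set and non-empty.
  curl --silent --show-error --fail -X POST \
    "https://bedrock.$AWS_REGION.amazonaws.com/anthropic/v1/sessions/$session_id/threads/$thread_id/archive" \
    -H 'anthropic-version: 2026-10-21' \
    -H 'anthropic-beta: managed-agents-2026-04-01' \
    --aws-sigv4 "aws:amz:$AWS_REGION:bedrock" \
    --user "$AWS_ACCESS_KEY_ID:$AWS_SECRET_ACCESS_KEY" \
    ${AWS_SESSION_TOKEN:+-H "x-amz-security-token: $AWS_SESSION_TOKEN"}
}
```

With the AWS variables exported, `archive_thread "$SESSION_ID" "$THREAD_ID"` writes the response body to standard output. The pattern check only catches malformed IDs; whether the thread exists is still decided by the server.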

### Response (200)

```json
{
  "id": "sthr_011CZkZVWa6oJjw1rgXZpnBt",
  "agent": {
    "id": "agent_011CZkYqphY8vELVzwCUpqiQ",
    "description": "A focused research subagent.",
    "mcp_servers": [],
    "model": {
      "id": "us.anthropic.claude-sonnet-5-5",
      "effort": {
        "type": "low"
      },
      "inference_geo": "inference_geo",
      "speed": "standard"
    },
    "name": "Researcher",
    "skills": [],
    "system": "You are a research subagent that gathers and summarises sources for the coordinating agent.",
    "tools": [
      {
        "configs": [],
        "default_config": {
          "enabled": true,
          "permission_policy": {
            "type": "always_ask"
          }
        },
        "type": "agent_toolset_20260401"
      }
    ],
    "type": "agent",
    "version": 1
  },
  "archived_at": null,
  "created_at": "2026-03-15T10:00:00Z",
  "parent_thread_id": null,
  "session_id": "sesn_011CZkZAtmR3yMPDzynEDxu7",
  "stats": {
    "active_seconds": 0,
    "duration_seconds": 0,
    "startup_seconds": 0
  },
  "status": "idle",
  "type": "session_thread",
  "updated_at": "2026-03-15T10:00:00Z",
  "usage": {
    "active_seconds": 0,
    "cache_creation": {
      "ephemeral_1h_input_tokens": 0,
      "ephemeral_5m_input_tokens": 0
    },
    "cache_read_input_tokens": 0,
    "input_tokens": 0,
    "list_cost": {
      "amount": "2500",
      "currency": "USD"
    },
    "output_tokens": 0,
    "server_tool_use": {
      "web_fetch_requests": 0,
      "web_search_requests": 3
    }
  }
}
```
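
`archived_at` is null until a thread is archived, so a caller can inspect it to confirm the thread's state. This is a minimal sketch using only standard text tools, assuming the `archived_at` key appears once in the response body; `read_archived_at` is a hypothetical helper, and the response string and its timestamp are made up for illustration.

```bash
# Hypothetical helper: read a thread object on stdin and print archived_at.
# Returns 1 when the field is null or missing.
# Assumption: "archived_at" occurs only once, as the top-level field.
read_archived_at() {
  local field
  # Match only the string form of the field, so null yields no match.
  field=$(grep -Eo '"archived_at"[[:space:]]*:[[:space:]]*"[^"]*"' | head -n 1)
  [ -n "$field" ] || return 1

  field=${field%\"}    # drop the closing quote
  field=${field##*\"}  # drop everything through the value's opening quote
  printf '%s\n' "$field"
}

# Made-up, abbreviated response body for illustration.
response='{"archived_at": "2026-03-15T10:05:00Z", "type": "session_thread"}'

if ts=$(printf '%s\n' "$response" | read_archived_at); then
  echo "archived at $ts"  # prints: archived at 2026-03-15T10:05:00Z
else
  echo "not archived"
fi
```

Where `jq` is available, `jq -er '.archived_at'` is likely the sturdier choice: it parses the JSON fully and exits nonzero when the value is null.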