---
title: Archive Session Thread
url: https://platform.claude.com/docs/en/api/beta/sessions/threads/archive
---

# Archive Session Thread

See the [Amazon Bedrock version](/docs/en/api/http/beta/bedrock/sessions/threads/archive.md) of this page.

**POST** `/v1/sessions/{session_id}/threads/{thread_id}/archive`

Archives a thread within a session and returns the thread object.

## Path parameters

- `session_id: string`

- `thread_id: string`
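
A minimal sketch of how the two path parameters fill the endpoint template. The helper name `archive_thread_path` and the sample IDs are hypothetical, and percent-encoding each segment is a defensive assumption rather than something this page requires.

```python
from urllib.parse import quote


def archive_thread_path(session_id: str, thread_id: str) -> str:
    """Hypothetical helper: fill in the archive endpoint's path template."""
    if not session_id or not thread_id:
        # An empty segment would produce a different, malformed path.
        raise ValueError("session_id and thread_id must be non-empty")
    # Assumption: encode each ID so a stray "/" cannot change the route.
    session = quote(session_id, safe="")
    thread = quote(thread_id, safe="")
    return f"/v1/sessions/{session}/threads/{thread}/archive"


# Placeholder IDs, not real identifier formats.
print(archive_thread_path("example-session", "example-thread"))
# /v1/sessions/example-session/threads/example-thread/archive
```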

## Headers

- `"anthropic-version": optional string`

  The version of the Claude API you want to use.

  Read more about [versioning and our version history](https://platform.claude.com/docs/en/api/versioning?sdk=http).

- `"anthropic-beta": optional array of AnthropicBeta`

  This endpoint is in beta: requests must send `managed-agents-2026-04-01` in this header, even though the header is typed as optional.

  - `string`

  - `"computer-use-2024-10-22"`

  - `"computer-use-2025-01-24"`

  - `"output-128k-2025-02-19"`

  - `"mcp-client-2025-04-04"`

  - `"mcp-client-2025-11-20"`

  - `"dev-full-thinking-2025-05-14"`

  - `"interleaved-thinking-2025-05-14"`

  - `"code-execution-2025-05-22"`

  - `"context-1m-2025-08-07"`

  - `"context-management-2025-06-27"`

  - `"model-context-window-exceeded-2025-08-26"`

  - `"fast-mode-2026-02-01"`

  - `"output-300k-2026-03-24"`

  - `"user-profiles-2026-03-24"`

  - `"user-profiles-2026-08-18"`

  - `"user-profiles-2026-09-04"`

  - `"advisor-tool-2026-03-01"`

  - `"managed-agents-2026-04-01"`

  - `"dreaming-2026-04-21"`

  - `"thinking-token-count-2026-05-13"`

  - `"server-side-fallback-2026-06-01"`

  - `"server-side-fallback-2026-07-01"`

  - `"fallback-credit-2026-06-01"`

  - `"fallback-credit-2026-07-01"`

  - `"agent-memory-2026-07-22"`

  - `"mid-conversation-tool-changes-2026-07-01"`

  - `"compact-2026-01-12"`

  - `"computer-use-2025-11-24"`

  - `"mcp-tunnels-2026-06-22"`

  - `"structured-outputs-2025-11-13"`

  - `"task-budgets-2026-03-13"`

  - `"thinking-display-updates-2026-08-18"`

  - `"mid-conversation-output-config-2026-07-01"`

  - `"thinking-binding-controls-2026-08-01"`

  - `"mid-conversation-system-clear-at-2026-08-21"`

  - `"compact-2026-09-04"`

  - `"inline-tools-2026-09-15"`

  - `"mcp-client-2026-09-15"`

  - `"ce-plugins-2026-09-01"`

  - `"spend-limit-reads-2026-09-26"`

  - `"telemetry-destinations-2026-08-11"`

  - `"webhooks-2026-10-07"`

  - `"admin-user-sign-out-2026-10-08"`

  - `"message-threads-2026-08-12"`

  - `"analytics-usage-cost-2026-08-24"`

  - `"experimental-claude-tag-2026-10-21"`

  - `"admin-ip-allowlist-2026-10-22"`

  - `"ce-claude-code-managed-settings-2026-10-06"`

  - `"ce-connectors-2026-09-16"`

  - `"ce-project-tags-2026-10-09"`

  - `"efs-2026-10-01"`

  - `"google-managed-data-controls-2026-09-01"`

  - `"mcp-client-2026-11-21"`

  - `"platform-efs-attestation-2026-11-05"`

  - `"resumption-2026-10-08"`

  - `"thinking-display-titles-2026-12-01"`

  - `"user-profiles-billing-2026-10-01"`

- `"anthropic-workspace-id": optional string`

  Optional header to select the Workspace for this request. The value is a Workspace ID (for example, `wrkspc_011CZkZaBF1tNoB5wlCeusgy`).

  Only needed for credentials that can act on more than one Workspace. A credential that belongs to a specific Workspace may omit it; if sent, it must match that Workspace.
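
One way to assemble these headers into an archive request is sketched below. The base URL, the `Authorization: Bearer` authentication header, the `2026-10-21` version value, and sending no request body follow the example on this page, and multiple beta names are joined with commas; the function names are hypothetical.

```python
import json
import urllib.request
from typing import Iterable, Optional
from urllib.parse import quote

BASE_URL = "https://api.anthropic.com"  # API host.
API_VERSION = "2026-10-21"  # See the versioning page.
REQUIRED_BETA = "managed-agents-2026-04-01"  # Required by this endpoint.


def build_archive_request(
    session_id: str,
    thread_id: str,
    api_key: str,
    extra_betas: Iterable[str] = (),
    workspace_id: Optional[str] = None,
) -> urllib.request.Request:
    """Hypothetical helper: build (but do not send) the archive request."""
    # Always include the required beta first and drop duplicates in order.
    betas = list(dict.fromkeys([REQUIRED_BETA, *extra_betas]))
    headers = {
        "Authorization": f"Bearer {api_key}",  # API-key authentication.
        "anthropic-version": API_VERSION,
        "anthropic-beta": ",".join(betas),  # Comma-separated.
    }
    # Only needed for credentials that can act on more than one Workspace.
    if workspace_id is not None:
        headers["anthropic-workspace-id"] = workspace_id
    session = quote(session_id, safe="")
    thread = quote(thread_id, safe="")
    url = f"{BASE_URL}/v1/sessions/{session}/threads/{thread}/archive"
    # No request body.
    return urllib.request.Request(url, headers=headers, method="POST")


def send(request: urllib.request.Request) -> dict:
    """Hypothetical helper: send the request and decode the JSON response."""
    with urllib.request.urlopen(request, timeout=30) as response:
        return json.load(response)
```

Keeping construction separate from sending makes the headers easy to inspect before any network call.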

## Returns

- `BetaManagedAgentsSessionThread object`

  An execution thread within a `session`. Each session has one primary thread plus zero or more child threads.

  - `type: "session_thread"`

  - `id: string`

    Unique identifier for this thread.

  - `agent: BetaManagedAgentsSessionThreadAgent or BetaManagedAgentsAdvisor or BetaManagedAgentsInlineAgent`

    Resolved agent definition for this thread. Snapshot of the agent at thread creation time.

    - `BetaManagedAgentsSessionThreadAgent object`

      Resolved `agent` definition for a single `session_thread`. Snapshot of the agent at thread creation time. The multiagent roster is not repeated here; read it from `Session.agent`.

      - `type: "agent"`

      - `id: string`

      - `description: string or null`

      - `execution_identity: BetaManagedAgentsExecutionIdentity`

        Execution principal snapshotted from the agent at session creation. Always present; `{"type": "service_account"}` when runs carry no customer-named principal.

        - `BetaManagedAgentsAWSRoleExecutionIdentity object`

          An AWS IAM role principal as returned in API responses.

          - `type: "aws_role"`

          - `role_arn: string`

            The IAM role's ARN.

        - `BetaManagedAgentsServiceAccountExecutionIdentity object`

          The Anthropic-managed service account as returned in API responses.

          - `type: "service_account"`

      - `mcp_servers: array of BetaManagedAgentsMCPServerURLDefinition`

        - `type: "url"`

        - `name: string`

        - `url: string`

      - `model: BetaManagedAgentsModelConfig`

        Model identifier and configuration.

        - `id: BetaManagedAgentsModel`

          The model that will power your agent.

          See [models](https://docs.anthropic.com/en/docs/models-overview) for additional details and options.

          - `"claude-opus-5-6"`

            Powerful intelligence for coding, knowledge work, and long-running agents

          - `"claude-sonnet-5-6"`

            Efficient model for coding and agents

          - `"claude-fable-5-2"`

            Built for the most ambitious work in coding, enterprise workflows, and the sciences

          - `"claude-haiku-5-5"`

            Fastest model for high-volume, real-time tasks

          - `"claude-sonnet-5-5"`

            Efficient model for coding and agents

          - `"claude-opus-5-5"`

            Powerful intelligence for coding, knowledge work, and long-running agents

          - `"claude-fable-5-1"`

            Frontier intelligence for ambitious tasks across coding, scientific discovery, and enterprise workflows

          - `"claude-sonnet-5"`

            Efficient model for coding and agents

          - `"claude-fable-5"`

            Next generation of intelligence for the hardest knowledge work and coding problems

          - `"claude-opus-5"`

            Powerful intelligence for long-running agents and coding

          - `"claude-opus-4-8"`

            Powerful intelligence for long-running agents and coding

          - `"claude-opus-4-7"`

            Powerful intelligence for long-running agents and coding

          - `"claude-opus-4-6"`

            Powerful intelligence for long-running agents and coding

          - `"claude-sonnet-4-6"`

            Best combination of speed and intelligence

          - `"claude-haiku-4-5"`

          - `"claude-haiku-4-5-20251001"`

          - `"claude-opus-4-5"`

            **Deprecated**: Will reach end-of-life on January 22, 2027. Please migrate to `claude-opus-5-5`. Visit https://docs.anthropic.com/en/docs/resources/model-deprecations for more information.

            Powerful intelligence for long-running agents and coding

          - `"claude-opus-4-5-20251101"`

            **Deprecated**: Will reach end-of-life on January 22, 2027. Please migrate to `claude-opus-5-5`. Visit https://docs.anthropic.com/en/docs/resources/model-deprecations for more information.

            Powerful intelligence for long-running agents and coding

          - `string`

        - `effort: optional BetaManagedAgentsEffortLow or BetaManagedAgentsEffortMedium or BetaManagedAgentsEffortHigh or 2 more`

          How hard Claude works on each inference call. One of `low`, `medium`, `high`, `xhigh`, `max`. Always present; resolved to the per-model default at save time when not supplied.

          - `BetaManagedAgentsEffortLow object`

            Low effort. Favors latency over reasoning depth.

            - `type: "low"`

          - `BetaManagedAgentsEffortMedium object`

            Medium effort. Balances latency and reasoning depth.

            - `type: "medium"`

          - `BetaManagedAgentsEffortHigh object`

            High effort. Favors reasoning depth.

            - `type: "high"`

          - `BetaManagedAgentsEffortXHigh object`

            Extra-high effort. Not all models accept this level.

            - `type: "xhigh"`

          - `BetaManagedAgentsEffortMax object`

            Maximum effort. Favors reasoning depth over latency.

            - `type: "max"`

        - `inference_geo: optional string`

          Geographic region for model inference. When unset, requests fall back to the workspace's `default_inference_geo`.

        - `speed: optional "standard" or "fast"`

          Inference speed mode. `fast` provides significantly faster output token generation at premium pricing. Defaults to `standard`. Not all models support `fast`; invalid combinations are rejected at create time.

          - `"standard"`

          - `"fast"`

      - `name: string`

      - `skills: array of BetaManagedAgentsAnthropicSkill or BetaManagedAgentsCustomSkill`

        - `BetaManagedAgentsAnthropicSkill object`

          A resolved Anthropic-managed skill.

          - `type: "anthropic"`

          - `skill_id: string`

          - `version: string`

        - `BetaManagedAgentsCustomSkill object`

          A resolved user-created custom skill.

          - `type: "custom"`

          - `skill_id: string`

          - `version: string`

      - `system: string or null`

      - `tools: array of BetaManagedAgentsAgentToolset20260401 or BetaManagedAgentsMCPToolset or BetaManagedAgentsCustomTool`

        - `BetaManagedAgentsAgentToolset20260401 object`

          - `type: "agent_toolset_20260401"`

          - `configs: array of BetaManagedAgentsAgentToolConfig`

            - `BetaManagedAgentsBashToolConfig object`

              Configuration for the bash tool.

              - `type: "bash"`

              - `enabled: boolean`

              - `name: "bash"`

              - `permission_policy: BetaManagedAgentsAlwaysAllowPolicy or BetaManagedAgentsAlwaysAskPolicy or BetaManagedAgentsAutoPolicy`

                Permission policy for tool execution.

                - `BetaManagedAgentsAlwaysAllowPolicy object`

                  Tool calls are automatically approved without user confirmation.

                  - `type: "always_allow"`

                - `BetaManagedAgentsAlwaysAskPolicy object`

                  Tool calls require user confirmation before execution.

                  - `type: "always_ask"`

                - `BetaManagedAgentsAutoPolicy object`

                  The server decides each tool call individually. Based on the tool, its input, and the session content so far, it allows calls it judges safe and denies calls it judges high-risk. When it cannot reach a judgment, the call evaluates to ask, or in some cases to deny (for example, when the organization is out of credits or has reached a spend limit).

                  - `type: "auto"`

            - `BetaManagedAgentsEditToolConfig object`

              Configuration for the edit tool.

              - `type: "edit"`

              - `enabled: boolean`

              - `name: "edit"`

              - `permission_policy: BetaManagedAgentsAlwaysAllowPolicy or BetaManagedAgentsAlwaysAskPolicy or BetaManagedAgentsAutoPolicy`

                Permission policy for tool execution.

                - `BetaManagedAgentsAlwaysAllowPolicy object`

                  Tool calls are automatically approved without user confirmation.

                - `BetaManagedAgentsAlwaysAskPolicy object`

                  Tool calls require user confirmation before execution.

                - `BetaManagedAgentsAutoPolicy object`

                  The server decides each tool call individually. Based on the tool, its input, and the session content so far, it allows calls it judges safe and denies calls it judges high-risk. When it cannot reach a judgment, the call evaluates to ask, or in some cases to deny (for example, when the organization is out of credits or has reached a spend limit).

            - `BetaManagedAgentsReadToolConfig object`

              Configuration for the read tool.

              - `type: "read"`

              - `enabled: boolean`

              - `name: "read"`

              - `permission_policy: BetaManagedAgentsAlwaysAllowPolicy or BetaManagedAgentsAlwaysAskPolicy or BetaManagedAgentsAutoPolicy`

                Permission policy for tool execution.

                - `BetaManagedAgentsAlwaysAllowPolicy object`

                  Tool calls are automatically approved without user confirmation.

                - `BetaManagedAgentsAlwaysAskPolicy object`

                  Tool calls require user confirmation before execution.

                - `BetaManagedAgentsAutoPolicy object`

                  The server decides each tool call individually. Based on the tool, its input, and the session content so far, it allows calls it judges safe and denies calls it judges high-risk. When it cannot reach a judgment, the call evaluates to ask, or in some cases to deny (for example, when the organization is out of credits or has reached a spend limit).

            - `BetaManagedAgentsWriteToolConfig object`

              Configuration for the write tool.

              - `type: "write"`

              - `enabled: boolean`

              - `name: "write"`

              - `permission_policy: BetaManagedAgentsAlwaysAllowPolicy or BetaManagedAgentsAlwaysAskPolicy or BetaManagedAgentsAutoPolicy`

                Permission policy for tool execution.

                - `BetaManagedAgentsAlwaysAllowPolicy object`

                  Tool calls are automatically approved without user confirmation.

                - `BetaManagedAgentsAlwaysAskPolicy object`

                  Tool calls require user confirmation before execution.

                - `BetaManagedAgentsAutoPolicy object`

                  The server decides each tool call individually. Based on the tool, its input, and the session content so far, it allows calls it judges safe and denies calls it judges high-risk. When it cannot reach a judgment, the call evaluates to ask, or in some cases to deny (for example, when the organization is out of credits or has reached a spend limit).

            - `BetaManagedAgentsGlobToolConfig object`

              Configuration for the glob tool.

              - `type: "glob"`

              - `enabled: boolean`

              - `name: "glob"`

              - `permission_policy: BetaManagedAgentsAlwaysAllowPolicy or BetaManagedAgentsAlwaysAskPolicy or BetaManagedAgentsAutoPolicy`

                Permission policy for tool execution.

                - `BetaManagedAgentsAlwaysAllowPolicy object`

                  Tool calls are automatically approved without user confirmation.

                - `BetaManagedAgentsAlwaysAskPolicy object`

                  Tool calls require user confirmation before execution.

                - `BetaManagedAgentsAutoPolicy object`

                  The server decides each tool call individually. Based on the tool, its input, and the session content so far, it allows calls it judges safe and denies calls it judges high-risk. When it cannot reach a judgment, the call evaluates to ask, or in some cases to deny (for example, when the organization is out of credits or has reached a spend limit).

            - `BetaManagedAgentsGrepToolConfig object`

              Configuration for the grep tool.

              - `type: "grep"`

              - `enabled: boolean`

              - `name: "grep"`

              - `permission_policy: BetaManagedAgentsAlwaysAllowPolicy or BetaManagedAgentsAlwaysAskPolicy or BetaManagedAgentsAutoPolicy`

                Permission policy for tool execution.

                - `BetaManagedAgentsAlwaysAllowPolicy object`

                  Tool calls are automatically approved without user confirmation.

                - `BetaManagedAgentsAlwaysAskPolicy object`

                  Tool calls require user confirmation before execution.

                - `BetaManagedAgentsAutoPolicy object`

                  The server decides each tool call individually. Based on the tool, its input, and the session content so far, it allows calls it judges safe and denies calls it judges high-risk. When it cannot reach a judgment, the call evaluates to ask, or in some cases to deny (for example, when the organization is out of credits or has reached a spend limit).

            - `BetaManagedAgentsWebFetchToolConfig object`

              Configuration for the `web_fetch` tool.

              - `type: "web_fetch"`

              - `enabled: boolean`

              - `name: "web_fetch"`

              - `permission_policy: BetaManagedAgentsAlwaysAllowPolicy or BetaManagedAgentsAlwaysAskPolicy or BetaManagedAgentsAutoPolicy`

                Permission policy for tool execution.

                - `BetaManagedAgentsAlwaysAllowPolicy object`

                  Tool calls are automatically approved without user confirmation.

                - `BetaManagedAgentsAlwaysAskPolicy object`

                  Tool calls require user confirmation before execution.

                - `BetaManagedAgentsAutoPolicy object`

                  The server decides each tool call individually. Based on the tool, its input, and the session content so far, it allows calls it judges safe and denies calls it judges high-risk. When it cannot reach a judgment, the call evaluates to ask, or in some cases to deny (for example, when the organization is out of credits or has reached a spend limit).

              - `url_sources: BetaManagedAgentsWebFetchURLSources or null`

                Which sources contribute URLs the tool may fetch, always in the object form. Null when not set, which allows every source.

                - `client_tool_results: BetaManagedAgentsWebFetchURLSourceToolFilter or null`

                  Which custom tools' results contribute URLs that may be fetched. Null when not set, which allows every custom tool's results.

                  - `BetaManagedAgentsWebFetchURLSourceAll object`

                    Every URL from this source may be fetched. This is the default.

                    - `type: "all"`

                  - `BetaManagedAgentsWebFetchURLSourceNone object`

                    This source contributes no URLs that may be fetched.

                    - `type: "none"`

                  - `BetaManagedAgentsWebFetchURLSourceOnly object`

                    Only the named tools' results contribute URLs that may be fetched.

                    - `type: "only"`

                    - `tools: array of BetaManagedAgentsWebFetchURLSourceToolReference`

                      The tools whose results contribute. Between 1 and 128 entries, each with a unique name. An empty list is rejected; use `none` to exclude every tool's results.

                      - `type: "tool_reference"`

                        Must be "tool_reference".

                      - `name: string`

                        Name of the tool. Matched exactly, including case.

                        minLength: 1, maxLength: 128

                  - `BetaManagedAgentsWebFetchURLSourceExcept object`

                    Every tool's results contribute URLs that may be fetched, except the named tools' results.

                    - `type: "except"`

                    - `tools: array of BetaManagedAgentsWebFetchURLSourceToolReference`

                      The tools whose results do not contribute. Between 1 and 128 entries, each with a unique name. An empty list is rejected; use `all` to include every tool's results.

                      - `type: "tool_reference"`

                        Must be "tool_reference".

                      - `name: string`

                        Name of the tool. Matched exactly, including case.

                        minLength: 1, maxLength: 128

                - `server_tool_results: BetaManagedAgentsWebFetchURLSourceToolFilter or null`

                  Which of the `web_search` and `web_fetch` tools' results contribute URLs that may be fetched. Null when not set, which allows both.

                - `user_input: BetaManagedAgentsWebFetchURLSourceUserInput or null`

                  Whether URLs in the text of user messages may be fetched. Null when not set, which allows them.

                  - `BetaManagedAgentsWebFetchURLSourceAll object`

                    Every URL from this source may be fetched. This is the default.

                  - `BetaManagedAgentsWebFetchURLSourceNone object`

                    This source contributes no URLs that may be fetched.

              - `allowed_domains: optional array of string`

              - `blocked_domains: optional array of string`

              - `max_content_tokens: optional number or null`

                format: int32

            - `BetaManagedAgentsWebSearchToolConfig object`

              Configuration for the `web_search` tool.

              - `type: "web_search"`

              - `enabled: boolean`

              - `name: "web_search"`

              - `permission_policy: BetaManagedAgentsAlwaysAllowPolicy or BetaManagedAgentsAlwaysAskPolicy or BetaManagedAgentsAutoPolicy`

                Permission policy for tool execution.

                - `BetaManagedAgentsAlwaysAllowPolicy object`

                  Tool calls are automatically approved without user confirmation.

                - `BetaManagedAgentsAlwaysAskPolicy object`

                  Tool calls require user confirmation before execution.

                - `BetaManagedAgentsAutoPolicy object`

                  The server decides each tool call individually. Based on the tool, its input, and the session content so far, it allows calls it judges safe and denies calls it judges high-risk. When it cannot reach a judgment, the call evaluates to ask, or in some cases to deny (for example, when the organization is out of credits or has reached a spend limit).

              - `allowed_domains: optional array of string`

              - `blocked_domains: optional array of string`

              - `user_location: optional BetaManagedAgentsUserLocation or null`

                Approximate user location for search result localization.

                - `type: "approximate"`

                  Location precision. Only "approximate" is supported.

                - `city: optional string or null`

                  City name.

                  minLength: 1, maxLength: 255

                - `country: optional string or null`

                  Two-letter ISO 3166-1 country code, uppercase.

                  pattern: `^[A-Z]{2}$`

                - `region: optional string or null`

                  Region or state name.

                  minLength: 1, maxLength: 255

                - `timezone: optional string or null`

                  IANA timezone identifier, e.g. "America/Los_Angeles".

                  minLength: 1, maxLength: 255

          - `default_config: BetaManagedAgentsAgentToolsetDefaultConfig`

            Resolved default configuration for agent tools.

            - `enabled: boolean`

            - `permission_policy: BetaManagedAgentsAlwaysAllowPolicy or BetaManagedAgentsAlwaysAskPolicy or BetaManagedAgentsAutoPolicy`

              Permission policy for tool execution.

              - `BetaManagedAgentsAlwaysAllowPolicy object`

                Tool calls are automatically approved without user confirmation.

              - `BetaManagedAgentsAlwaysAskPolicy object`

                Tool calls require user confirmation before execution.

              - `BetaManagedAgentsAutoPolicy object`

                The server decides each tool call individually. Based on the tool, its input, and the session content so far, it allows calls it judges safe and denies calls it judges high-risk. When it cannot reach a judgment, the call evaluates to ask, or in some cases to deny (for example, when the organization is out of credits or has reached a spend limit).

        - `BetaManagedAgentsMCPToolset object`

          - `type: "mcp_toolset"`

          - `configs: array of BetaManagedAgentsMCPToolConfig`

            - `enabled: boolean`

            - `name: string`

            - `permission_policy: BetaManagedAgentsAlwaysAllowPolicy or BetaManagedAgentsAlwaysAskPolicy or BetaManagedAgentsAutoPolicy`

              Permission policy for tool execution.

              - `BetaManagedAgentsAlwaysAllowPolicy object`

                Tool calls are automatically approved without user confirmation.

              - `BetaManagedAgentsAlwaysAskPolicy object`

                Tool calls require user confirmation before execution.

              - `BetaManagedAgentsAutoPolicy object`

                The server decides each tool call individually. Based on the tool, its input, and the session content so far, it allows calls it judges safe and denies calls it judges high-risk. When it cannot reach a judgment, the call evaluates to ask, or in some cases to deny (for example, when the organization is out of credits or has reached a spend limit).

          - `default_config: BetaManagedAgentsMCPToolsetDefaultConfig`

            Resolved default configuration for all tools from an MCP server.

            - `enabled: boolean`

            - `permission_policy: BetaManagedAgentsAlwaysAllowPolicy or BetaManagedAgentsAlwaysAskPolicy or BetaManagedAgentsAutoPolicy`

              Permission policy for tool execution.

              - `BetaManagedAgentsAlwaysAllowPolicy object`

                Tool calls are automatically approved without user confirmation.

              - `BetaManagedAgentsAlwaysAskPolicy object`

                Tool calls require user confirmation before execution.

              - `BetaManagedAgentsAutoPolicy object`

                The server decides each tool call individually. Based on the tool, its input, and the session content so far, it allows calls it judges safe and denies calls it judges high-risk. When it cannot reach a judgment, the call evaluates to ask, or in some cases to deny (for example, when the organization is out of credits or has reached a spend limit).

          - `mcp_server_name: string`

        - `BetaManagedAgentsCustomTool object`

          A custom tool as returned in API responses.

          - `type: "custom"`

          - `description: string`

          - `input_schema: BetaManagedAgentsCustomToolInputSchema`

            JSON Schema for custom tool input parameters.

            - `type: "object"`

            - `properties: optional map[unknown] or null`

            - `required: optional array of string or null`

          - `name: string`

          - `permission_policy: optional BetaManagedAgentsAlwaysAllowPolicy or BetaManagedAgentsAlwaysAskPolicy or BetaManagedAgentsAutoPolicy`

            Permission policy for this tool. May be absent when no policy was set, in which case `always_allow` applies.

            - `BetaManagedAgentsAlwaysAllowPolicy object`

              Tool calls are automatically approved without user confirmation.

            - `BetaManagedAgentsAlwaysAskPolicy object`

              Tool calls require user confirmation before execution.

            - `BetaManagedAgentsAutoPolicy object`

              The server decides each tool call individually. Based on the tool, its input, and the session content so far, it allows calls it judges safe and denies calls it judges high-risk. When it cannot reach a judgment, the call evaluates to ask, or in some cases to deny (for example, when the organization is out of credits or has reached a spend limit).

      - `version: number`

        format: int32

    - `BetaManagedAgentsAdvisor object`

      Platform advisor roster entry: a model the session's primary thread may consult mid-turn.

      - `type: "advisor"`

      - `model: string`

        The advisor model ID.

    - `BetaManagedAgentsInlineAgent object`

      An agent that has no Agent resource, and so no `id` or `version`. It is defined inline, in a workflow run's plan or when a session thread is spawned, and is not saved.

      - `type: "inline"`

      - `description: string or null`

      - `execution_identity: BetaManagedAgentsExecutionIdentity`

        The session's execution principal.

      - `mcp_servers: array of BetaManagedAgentsMCPServerURLDefinition`

        - `type: "url"`

        - `name: string`

        - `url: string`

      - `model: BetaManagedAgentsModelConfig`

        Model identifier and configuration.

      - `name: string`

        The name given in the agent's definition, or one assigned by the server.

      - `skills: array of BetaManagedAgentsAnthropicSkill or BetaManagedAgentsCustomSkill`

        - `BetaManagedAgentsAnthropicSkill object`

          A resolved Anthropic-managed skill.

        - `BetaManagedAgentsCustomSkill object`

          A resolved user-created custom skill.

      - `system: string or null`

      - `tools: array of BetaManagedAgentsAgentToolset20260401 or BetaManagedAgentsMCPToolset or BetaManagedAgentsCustomTool`

        - `BetaManagedAgentsAgentToolset20260401 object`

        - `BetaManagedAgentsMCPToolset object`

        - `BetaManagedAgentsCustomTool object`

          A custom tool as returned in API responses.

  - `archived_at: string or null`

    When the thread was archived. Null if not archived.

    format: date-time

  - `created_at: string`

    When the thread was created.

    format: date-time

  - `parent_thread_id: string or null`

    ID of the parent thread that spawned this thread. Null for the primary thread.

  - `session_id: string`

    ID of the session this thread belongs to.

  - `stats: BetaManagedAgentsSessionThreadStats or null`

    Timing statistics for this thread. Null until the thread's first status transition.

    - `active_seconds: optional number`

      Cumulative time in seconds the thread spent actively running. Excludes idle time.

      format: double

    - `duration_seconds: optional number`

      Elapsed time in seconds since thread creation. For archived threads, frozen at the final update.

      format: double

    - `startup_seconds: optional number`

      Time in seconds the thread took to begin running. Zero for child threads, which start immediately.

      format: double

  - `status: BetaManagedAgentsSessionThreadStatus`

    Current execution status of the thread.

    - `"running"`

    - `"idle"`

    - `"rescheduling"`

    - `"terminated"`

  - `updated_at: string`

    When the thread was last updated.

    format: date-time

  - `usage: BetaManagedAgentsSessionThreadUsage or null`

    Cumulative token usage for this thread. Null until the thread's first idle transition.

    - `active_seconds: optional number`

      Cumulative time in seconds this thread spent in running status. Equal to `stats.active_seconds`; surfaced here so a thread's usage carries every quantity its cost is priced on.

      format: double

    - `cache_creation: optional BetaManagedAgentsCacheCreationUsage`

      Tokens used to create prompt cache entries, broken down by cache TTL.

      - `ephemeral_1h_input_tokens: optional number`

        Tokens used to create 1-hour ephemeral cache entries.

        format: int64

      - `ephemeral_5m_input_tokens: optional number`

        Tokens used to create 5-minute ephemeral cache entries.

        format: int64

    - `cache_read_input_tokens: optional number`

      Total tokens read from the prompt cache.

      format: int64

    - `input_tokens: optional number`

      Total input tokens consumed across all turns.

      format: int64

    - `list_cost: optional BetaMonetaryAmount or null`

      Cumulative list cost of this thread across all turns, priced at public list rates. Absent until cost tracking is available for the thread. Per-thread costs do not sum exactly to the session figure for two reasons: each figure is rounded to the nearest cent independently (for example, two threads that cost 0.4 cents each both round to 0 cents, while their combined 0.8 cents rounds to 1 cent), and the session's aggregate `usage.list_cost` also includes session runtime. The session figure is authoritative and is the one budgets are enforced against.

      - `amount: string`

        Amount in minor units of the currency, as an integer decimal string with no leading zeros: "2500" is $25.00 and "50" is $0.50. The value is a string rather than a number so that no floating-point rounding is ever applied.

        maxLength: 19, pattern: ^(0|[1-9]\d*)$

      - `currency: BetaCurrency`

        Uppercase ISO 4217 currency code. `USD` is currently the only supported currency; the accepted set is closed and grows only when a new currency is priced.

    - `output_tokens: optional number`

      Total output tokens generated across all turns.

      format: int64

    - `server_tool_use: optional BetaManagedAgentsServerToolUsage or null`

      Cumulative server-executed tool usage across all turns of this thread. Absent until server-tool tracking is available for the thread.

      - `web_fetch_requests: optional number`

        Number of server-executed web fetch requests.

        format: int32

      - `web_search_requests: optional number`

        Number of server-executed web search requests.

        format: int32

  - `workflow_run_id: string or null`

    Identifier of the workflow run that created the thread. Null if the thread was not created by a workflow run.
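
Because `usage.list_cost.amount` is a string of minor units, it can be displayed without converting it to a number. The following is a minimal sketch that validates the value against the schema constraints and inserts the decimal point by string slicing. The function name `format_list_cost` is hypothetical, and the sketch assumes two minor-unit digits per major unit, which holds for `USD`.

```bash
# Hypothetical helper: print a minor-unit amount string as a decimal value.
# Assumption: two minor-unit digits per major unit (true for USD).
format_list_cost() {
  local amount="$1" currency="$2" major minor

  # Reject empty values, non-digits, and leading zeros (schema pattern).
  case "$amount" in
    ''|*[!0-9]*|0?*)
      echo "invalid amount: $amount" >&2
      return 1
      ;;
  esac

  # Enforce the schema's maxLength of 19.
  if [ "${#amount}" -gt 19 ]; then
    echo "amount too long: $amount" >&2
    return 1
  fi

  # Left-pad to three digits so there is always a major-unit digit.
  while [ "${#amount}" -lt 3 ]; do
    amount="0$amount"
  done

  major="${amount%??}"        # everything except the last two digits
  minor="${amount#"$major"}"  # the last two digits
  echo "$major.$minor $currency"
}

format_list_cost 2500 USD  # prints "25.00 USD"
format_list_cost 50 USD    # prints "0.50 USD"
```

Slicing the string avoids floating-point rounding, and it also avoids overflow: a 19-digit value can exceed the range of a signed 64-bit integer.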

## Example

```bash
curl "https://api.anthropic.com/v1/sessions/$SESSION_ID/threads/$THREAD_ID/archive" \
    -X POST \
    -H 'Content-Length: 0' \
    -H 'anthropic-version: 2026-10-21' \
    -H 'anthropic-beta: managed-agents-2026-04-01' \
    -H "Authorization: Bearer $ANTHROPIC_API_KEY"
```
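
The endpoint takes a single `thread_id`, so one way to archive several threads is to repeat the request. This is a minimal sketch that reuses the URL and headers from the request above and adds curl's `--fail` flag so that HTTP error responses produce a nonzero exit status. The function names `archive_thread` and `archive_threads` are hypothetical, and continuing after a failed request is a design assumption rather than API behavior.

```bash
# Hypothetical helper: archive one thread and print the response body.
# --fail makes curl exit nonzero on HTTP status 400 or above.
archive_thread() {
  curl --silent --show-error --fail \
      "https://api.anthropic.com/v1/sessions/$1/threads/$2/archive" \
      -X POST \
      -H 'Content-Length: 0' \
      -H 'anthropic-version: 2026-10-21' \
      -H 'anthropic-beta: managed-agents-2026-04-01' \
      -H "Authorization: Bearer $ANTHROPIC_API_KEY"
}

# Hypothetical helper: archive each listed thread in one session.
# Assumption: a failure should be reported without stopping the loop.
archive_threads() {
  local session_id="$1" failures=0 thread_id
  shift
  for thread_id in "$@"; do
    if ! archive_thread "$session_id" "$thread_id" >/dev/null; then
      echo "failed to archive $thread_id" >&2
      failures=$((failures + 1))
    fi
  done
  # Succeed only if every request succeeded.
  [ "$failures" -eq 0 ]
}

# Usage (THREAD_A and THREAD_B are placeholder variables):
# archive_threads "$SESSION_ID" "$THREAD_A" "$THREAD_B"
```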

### Response (200)

```json
{
  "id": "sthr_011CZkZVWa6oJjw1rgXZpnBt",
  "agent": {
    "id": "agent_011CZkYqphY8vELVzwCUpqiQ",
    "description": "A focused research subagent.",
    "execution_identity": {
      "type": "service_account"
    },
    "mcp_servers": [],
    "model": {
      "id": "claude-opus-5-5",
      "effort": {
        "type": "low"
      },
      "inference_geo": "inference_geo",
      "speed": "standard"
    },
    "name": "Researcher",
    "skills": [],
    "system": "You are a research subagent that gathers and summarises sources for the coordinating agent.",
    "tools": [
      {
        "configs": [],
        "default_config": {
          "enabled": true,
          "permission_policy": {
            "type": "always_ask"
          }
        },
        "type": "agent_toolset_20260401"
      }
    ],
    "type": "agent",
    "version": 1
  },
  "archived_at": null,
  "created_at": "2026-03-15T10:00:00Z",
  "parent_thread_id": null,
  "session_id": "sesn_011CZkZAtmR3yMPDzynEDxu7",
  "stats": {
    "active_seconds": 0,
    "duration_seconds": 0,
    "startup_seconds": 0
  },
  "status": "idle",
  "type": "session_thread",
  "updated_at": "2026-03-15T10:00:00Z",
  "usage": {
    "active_seconds": 0,
    "cache_creation": {
      "ephemeral_1h_input_tokens": 0,
      "ephemeral_5m_input_tokens": 0
    },
    "cache_read_input_tokens": 0,
    "input_tokens": 0,
    "list_cost": {
      "amount": "2500",
      "currency": "USD"
    },
    "output_tokens": 0,
    "server_tool_use": {
      "web_fetch_requests": 0,
      "web_search_requests": 3
    }
  },
  "workflow_run_id": null
}
```
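
Several response fields are nullable or optional: `archived_at`, `parent_thread_id`, and `usage` can be null, and `usage.list_cost` can be absent. The following is a minimal sketch of reading them defensively, assuming `jq` is installed. The function name `summarize_thread`, the file name `thread.json`, and the `unavailable` fallback label are hypothetical.

```bash
# Hypothetical helper: summarize a session thread object read from stdin.
# Assumption: jq is installed. In jq, indexing null yields null, so a null
# `usage` falls through to the "unavailable" label via the // operator.
summarize_thread() {
  jq -r '
    "archived: \(.archived_at != null)",
    "primary: \(.parent_thread_id == null)",
    "status: \(.status)",
    "input_tokens: \(.usage.input_tokens // "unavailable")",
    "output_tokens: \(.usage.output_tokens // "unavailable")",
    "list_cost_minor_units: \(.usage.list_cost.amount // "unavailable")"
  '
}

# Usage (thread.json is a hypothetical file holding a saved response):
# summarize_thread < thread.json
```

The fallback is a label rather than `0` so that "not yet tracked" stays distinguishable from a real count of zero.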

## Example (Claude Platform on AWS)

```bash
curl "https://aws-external-anthropic.$AWS_REGION.api.aws/v1/sessions/$SESSION_ID/threads/$THREAD_ID/archive" \
    -X POST \
    -H 'anthropic-version: 2026-10-21' \
    -H 'anthropic-beta: managed-agents-2026-04-01' \
    --aws-sigv4 "aws:amz:$AWS_REGION:aws-external-anthropic" \
    --user "$AWS_ACCESS_KEY_ID:$AWS_SECRET_ACCESS_KEY" \
    -H "x-amz-security-token: $AWS_SESSION_TOKEN" \
    -H "anthropic-workspace-id: $ANTHROPIC_AWS_WORKSPACE_ID"
```

## Example (Google Cloud, Anthropic managed)

```bash
curl "https://claude.googleapis.com/v1/projects/$ANTHROPIC_GOOGLE_CLOUD_PROJECT/locations/global/workspaces/$ANTHROPIC_GOOGLE_CLOUD_WORKSPACE_ID/invoke/v1/sessions/$SESSION_ID/threads/$THREAD_ID/archive" \
    -X POST \
    -H 'Content-Length: 0' \
    -H 'anthropic-version: 2026-10-21' \
    -H 'anthropic-beta: managed-agents-2026-04-01' \
    -H "Authorization: Bearer $(gcloud auth application-default print-access-token)"
```
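
The Claude API, AWS, and Google Cloud requests share the same `/v1/sessions/{session_id}/threads/{thread_id}/archive` suffix and differ in their base URL and authentication. The following minimal sketch builds the URL for each platform from the same environment variables those requests use. The function name `archive_url`, the platform labels, and the sample region and IDs are hypothetical, and authentication headers still need to be supplied per platform.

```bash
# Hypothetical helper: print the archive URL for a platform.
# The labels anthropic, aws, and gcp are assumptions for this sketch.
archive_url() {
  local platform="$1"
  local suffix="v1/sessions/$2/threads/$3/archive"
  case "$platform" in
    anthropic)
      echo "https://api.anthropic.com/$suffix"
      ;;
    aws)
      echo "https://aws-external-anthropic.$AWS_REGION.api.aws/$suffix"
      ;;
    gcp)
      echo "https://claude.googleapis.com/v1/projects/$ANTHROPIC_GOOGLE_CLOUD_PROJECT/locations/global/workspaces/$ANTHROPIC_GOOGLE_CLOUD_WORKSPACE_ID/invoke/$suffix"
      ;;
    *)
      echo "unknown platform: $platform" >&2
      return 1
      ;;
  esac
}

# Placeholder region and IDs, for illustration only.
AWS_REGION=us-east-1
archive_url aws sesn_example sthr_example
```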