---
title: Archive Tunnel
url: https://platform.claude.com/docs/en/api/beta/tunnels/archive
---

# Archive Tunnel

**POST** `/v1/tunnels/{tunnel_id}/archive`

The Tunnels API is in research preview. It requires the `anthropic-beta: mcp-tunnels-2026-06-22` header and may change without a deprecation period. It supersedes the Admin API endpoints at `/v1/organizations/tunnels`, which remain available during a migration window.

Archives a tunnel. Archival is irreversible: every non-archived certificate on the tunnel is archived in the same operation, the hostname is retired and never re-allocated, and the tunnel token is invalidated. The call is idempotent: repeating it on an already-archived tunnel changes nothing and returns the tunnel.
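
Because repeating the call changes nothing, a client can resend it after a timeout without knowing whether the first attempt succeeded. A minimal sketch, assuming `ANTHROPIC_API_KEY` is set: the `archive_tunnel` name, the ID check, the retry count, and the timeout are illustrative choices, not part of the API.

```bash
# Hypothetical helper: archive the tunnel whose ID is given as $1.
archive_tunnel() {
  # Archival is irreversible, so reject anything without the tnl_ prefix.
  case "$1" in
    tnl_?*) ;;
    *) echo "not a tunnel ID: $1" >&2; return 2 ;;
  esac

  # --retry resends on transient failures such as timeouts and HTTP 503.
  # The values 3 and 30 (seconds) are assumptions; tune them as needed.
  curl "https://api.anthropic.com/v1/tunnels/$1/archive" \
      --silent --show-error --fail \
      --retry 3 --max-time 30 \
      -X POST \
      -H 'Content-Length: 0' \
      -H 'anthropic-version: 2026-10-21' \
      -H 'anthropic-beta: mcp-tunnels-2026-06-22' \
      -H "Authorization: Bearer $ANTHROPIC_API_KEY"
}
```

Call it as `archive_tunnel "$TUNNEL_ID"`. With `--fail`, curl exits non-zero on an HTTP error status, so a calling script can stop instead of treating an error body as a tunnel.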

## Path parameters

- `tunnel_id: string`

  ID of the tunnel (`tnl_...`).

## Headers

- `"anthropic-version": optional string`

  The version of the Claude API you want to use.

  See [versioning and version history](https://platform.claude.com/docs/en/api/versioning?sdk=http) for details.

- `"anthropic-beta": optional array of AnthropicBeta`

  Although the header is typed as optional, this endpoint is in beta, so requests must include `mcp-tunnels-2026-06-22` in it.

  - `string`

  - `"computer-use-2024-10-22"`

  - `"computer-use-2025-01-24"`

  - `"output-128k-2025-02-19"`

  - `"mcp-client-2025-04-04"`

  - `"mcp-client-2025-11-20"`

  - `"dev-full-thinking-2025-05-14"`

  - `"interleaved-thinking-2025-05-14"`

  - `"code-execution-2025-05-22"`

  - `"context-1m-2025-08-07"`

  - `"context-management-2025-06-27"`

  - `"model-context-window-exceeded-2025-08-26"`

  - `"fast-mode-2026-02-01"`

  - `"output-300k-2026-03-24"`

  - `"user-profiles-2026-03-24"`

  - `"user-profiles-2026-08-18"`

  - `"user-profiles-2026-09-04"`

  - `"advisor-tool-2026-03-01"`

  - `"managed-agents-2026-04-01"`

  - `"dreaming-2026-04-21"`

  - `"thinking-token-count-2026-05-13"`

  - `"server-side-fallback-2026-06-01"`

  - `"server-side-fallback-2026-07-01"`

  - `"fallback-credit-2026-06-01"`

  - `"fallback-credit-2026-07-01"`

  - `"agent-memory-2026-07-22"`

  - `"mid-conversation-tool-changes-2026-07-01"`

  - `"compact-2026-01-12"`

  - `"computer-use-2025-11-24"`

  - `"mcp-tunnels-2026-06-22"`

  - `"structured-outputs-2025-11-13"`

  - `"task-budgets-2026-03-13"`

  - `"thinking-display-updates-2026-08-18"`

  - `"mid-conversation-output-config-2026-07-01"`

  - `"thinking-binding-controls-2026-08-01"`

  - `"mid-conversation-system-clear-at-2026-08-21"`

  - `"compact-2026-09-04"`

  - `"inline-tools-2026-09-15"`

  - `"mcp-client-2026-09-15"`

  - `"ce-plugins-2026-09-01"`

  - `"spend-limit-reads-2026-09-26"`

  - `"telemetry-destinations-2026-08-11"`

  - `"webhooks-2026-10-07"`

  - `"admin-user-sign-out-2026-10-08"`

  - `"message-threads-2026-08-12"`

  - `"analytics-usage-cost-2026-08-24"`

  - `"experimental-claude-tag-2026-10-21"`

  - `"admin-ip-allowlist-2026-10-22"`

  - `"ce-claude-code-managed-settings-2026-10-06"`

  - `"ce-connectors-2026-09-16"`

  - `"ce-project-tags-2026-10-09"`

  - `"efs-2026-10-01"`

  - `"google-managed-data-controls-2026-09-01"`

  - `"mcp-client-2026-11-21"`

  - `"platform-efs-attestation-2026-11-05"`

  - `"resumption-2026-10-08"`

  - `"thinking-display-titles-2026-12-01"`

  - `"user-profiles-billing-2026-10-01"`

- `"anthropic-workspace-id": optional string`

  Selects the Workspace for this request. The value is a Workspace ID (for example, `wrkspc_011CZkZaBF1tNoB5wlCeusgy`).

  Only needed for credentials that can act on more than one Workspace. A credential that belongs to a specific Workspace may omit it; if sent, it must match that Workspace.
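
One way to apply these rules is to always send the beta header and add the Workspace header only when a Workspace is chosen. A minimal sketch, assuming `ANTHROPIC_API_KEY` is set: the `tunnel_headers` function and the `WORKSPACE_ID` variable are hypothetical names.

```bash
# Hypothetical helper: print the request headers, one per line.
tunnel_headers() {
  echo 'anthropic-version: 2026-10-21'
  echo 'anthropic-beta: mcp-tunnels-2026-06-22'  # required by this endpoint
  printf 'Authorization: Bearer %s\n' "$ANTHROPIC_API_KEY"

  # WORKSPACE_ID is an assumed variable; omit the header when it is unset or empty.
  if [ -n "${WORKSPACE_ID:-}" ]; then
    printf 'anthropic-workspace-id: %s\n' "$WORKSPACE_ID"
  fi
}
```

curl 7.55.0 and later can read headers from standard input, as in `tunnel_headers | curl -H @- ...`, which also keeps the key out of curl's command-line arguments.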

## Returns

- `BetaTunnel object`

  An MCP tunnel.

  - `type: "tunnel"`

  - `id: string`

    Unique identifier for the tunnel, prefixed with `tnl_`.

  - `archived_at: string or null`

    RFC 3339 datetime string indicating when the tunnel was archived. Null if it is not archived.

    format: date-time

  - `created_at: string`

    RFC 3339 datetime string indicating when the tunnel was created.

    format: date-time

  - `display_name: string or null`

    Human-readable name for the tunnel (1-255 characters). Null if unset or withheld.

  - `domain: string`

    Anthropic-assigned hostname for the tunnel. MCP server URLs whose host is a subdomain of this value are routed through the tunnel. Globally unique and never reused, even after the tunnel is archived.
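
Before archiving, it can help to find the MCP server URLs that depend on the tunnel's `domain`. This is a client-side sketch of the subdomain rule, not the server's matching logic. The `uses_tunnel` name is hypothetical.

```bash
# Hypothetical helper: succeed if URL $1 has a host under tunnel domain $2.
# The parenthesized body runs in a subshell, so its variables do not leak.
uses_tunnel() (
  host=${1#*://}          # drop the scheme
  host=${host%%[/?#]*}    # drop path, query, and fragment
  host=${host##*@}        # drop any user info
  host=${host%%:*}        # drop the port

  domain=$2

  # Succeed when the host is a subdomain of the tunnel domain.
  case "$host" in
    ?*."$domain") return 0 ;;
    *) return 1 ;;
  esac
)
```

With the placeholder domain `t1.example.com`, `https://mcp.t1.example.com/sse` matches, while `https://evilt1.example.com/` does not, because the dot before the domain is required.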

## Example

```bash
# Set TUNNEL_ID (tnl_...) and ANTHROPIC_API_KEY first. Archival cannot be undone.
curl "https://api.anthropic.com/v1/tunnels/$TUNNEL_ID/archive" \
    -X POST \
    -H 'Content-Length: 0' \
    -H 'anthropic-version: 2026-10-21' \
    -H 'anthropic-beta: mcp-tunnels-2026-06-22' \
    -H "Authorization: Bearer $ANTHROPIC_API_KEY"
```

### Response (200)

```json
{
  "id": "id",
  "archived_at": "2019-12-27T18:11:19.117Z",
  "created_at": "2019-12-27T18:11:19.117Z",
  "display_name": "display_name",
  "domain": "domain",
  "type": "tunnel"
}
```
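
A non-null `archived_at` in the response indicates that the tunnel is archived. A minimal sketch for reading it without extra tools, assuming the input is a single tunnel object with the key and its value on the same line; the `archived_at` function is hypothetical.

```bash
# Hypothetical helper: read a tunnel object on stdin and print its
# archived_at timestamp. Prints nothing when the field is null.
# Assumption: one object, with the key and value on the same line.
archived_at() {
  sed -n 's/.*"archived_at"[[:space:]]*:[[:space:]]*"\([^"]*\)".*/\1/p'
}
```

Pipe the curl output into `archived_at` and treat empty output as not archived. Where `jq` is available, `jq -r '.archived_at // empty'` does the same with a real JSON parser and is the more robust choice.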