---
title: Archive Tunnel
url: https://platform.claude.com/docs/en/api/beta/organization/mcp_tunnels/archive
---

# Archive Tunnel

**POST** `/v1/organizations/tunnels/{tunnel_id}/archive`

**Deprecated.** This Admin API endpoint is superseded by `/v1/tunnels` on the Claude API and will be removed after a migration window. New integrations should use [`/v1/tunnels`](https://platform.claude.com/docs/en/api/beta/tunnels?sdk=http) with the `anthropic-beta: mcp-tunnels-2026-06-22` header and a WIF token carrying the `workspace:manage_tunnels` scope. Existing integrations continue to work with the `mcp-tunnels-2026-05-19` header and `org:manage_tunnels` scope during the migration window.

Archive a tunnel. Archival is irreversible.

Every non-archived certificate on the tunnel is archived in the same
operation, the hostname is retired and never re-allocated, and the
tunnel token is invalidated. Retrying against an already-archived
tunnel changes nothing and returns the tunnel.
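
Because a repeated call changes nothing, a client can resend the request when it cannot tell whether the first attempt succeeded. The following is a minimal sketch of such a retry loop. The `archive_tunnel` helper is hypothetical, and the three-attempt limit, the linear backoff, and the set of statuses treated as transient are assumptions, not documented behavior.

```bash
# Hypothetical helper: archive a tunnel, retrying transient failures.
# Prints the final HTTP status and returns 0 only on 200.
archive_tunnel() {
  tunnel_id=$1
  attempt=1
  while :; do
    # curl reports 000 as the status when no response arrives.
    status=$(curl -s -o /dev/null -w '%{http_code}' -X POST \
      "https://api.anthropic.com/v1/organizations/tunnels/$tunnel_id/archive" \
      -H 'Content-Length: 0' \
      -H 'anthropic-version: 2026-10-21' \
      -H 'anthropic-beta: mcp-tunnels-2026-05-19' \
      -H "Authorization: Bearer $ANTHROPIC_API_KEY") || true

    case "$status" in
      200) echo "$status"; return 0 ;;
      000|429|5??) ;;                  # Assumption: these are worth retrying.
      *) echo "$status"; return 1 ;;   # Any other status is treated as final.
    esac

    # Assumption: give up after three attempts, waiting 1s and then 2s.
    if [ "$attempt" -ge 3 ]; then
      echo "$status"
      return 1
    fi
    sleep "$attempt"
    attempt=$((attempt + 1))
  done
}
```

Call it as `archive_tunnel "$TUNNEL_ID"`. Check the ID first, since the first successful call cannot be undone.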

## Path parameters

- `tunnel_id: string`

  ID of the Tunnel.

## Headers

- `"anthropic-version": optional string`

  The version of the Claude API you want to use.

  See [versioning and version history](https://platform.claude.com/docs/en/api/versioning?sdk=http) for details.

- `"anthropic-beta": array of AnthropicBeta`

  This endpoint is in beta: requests must send `mcp-tunnels-2026-05-19` in this header. That value is not among the enumerated values below; pass it as a `string`.

  - `string`

  - `"computer-use-2024-10-22"`

  - `"computer-use-2025-01-24"`

  - `"output-128k-2025-02-19"`

  - `"mcp-client-2025-04-04"`

  - `"mcp-client-2025-11-20"`

  - `"dev-full-thinking-2025-05-14"`

  - `"interleaved-thinking-2025-05-14"`

  - `"code-execution-2025-05-22"`

  - `"context-1m-2025-08-07"`

  - `"context-management-2025-06-27"`

  - `"model-context-window-exceeded-2025-08-26"`

  - `"fast-mode-2026-02-01"`

  - `"output-300k-2026-03-24"`

  - `"user-profiles-2026-03-24"`

  - `"user-profiles-2026-08-18"`

  - `"user-profiles-2026-09-04"`

  - `"advisor-tool-2026-03-01"`

  - `"managed-agents-2026-04-01"`

  - `"dreaming-2026-04-21"`

  - `"thinking-token-count-2026-05-13"`

  - `"server-side-fallback-2026-06-01"`

  - `"server-side-fallback-2026-07-01"`

  - `"fallback-credit-2026-06-01"`

  - `"fallback-credit-2026-07-01"`

  - `"agent-memory-2026-07-22"`

  - `"mid-conversation-tool-changes-2026-07-01"`

  - `"compact-2026-01-12"`

  - `"computer-use-2025-11-24"`

  - `"mcp-tunnels-2026-06-22"`

  - `"structured-outputs-2025-11-13"`

  - `"task-budgets-2026-03-13"`

  - `"thinking-display-updates-2026-08-18"`

  - `"mid-conversation-output-config-2026-07-01"`

  - `"thinking-binding-controls-2026-08-01"`

  - `"mid-conversation-system-clear-at-2026-08-21"`

  - `"compact-2026-09-04"`

  - `"inline-tools-2026-09-15"`

  - `"mcp-client-2026-09-15"`

  - `"ce-plugins-2026-09-01"`

  - `"spend-limit-reads-2026-09-26"`

  - `"telemetry-destinations-2026-08-11"`

  - `"webhooks-2026-10-07"`

  - `"admin-user-sign-out-2026-10-08"`

  - `"message-threads-2026-08-12"`

  - `"analytics-usage-cost-2026-08-24"`

  - `"experimental-claude-tag-2026-10-21"`

  - `"admin-ip-allowlist-2026-10-22"`

  - `"ce-claude-code-managed-settings-2026-10-06"`

  - `"ce-connectors-2026-09-16"`

  - `"ce-project-tags-2026-10-09"`

  - `"efs-2026-10-01"`

  - `"google-managed-data-controls-2026-09-01"`

  - `"mcp-client-2026-11-21"`

  - `"platform-efs-attestation-2026-11-05"`

  - `"resumption-2026-10-08"`

  - `"thinking-display-titles-2026-12-01"`

  - `"user-profiles-billing-2026-10-01"`

## Returns

- `BetaOrganizationTunnel object`

  - `type: "tunnel"`

    Object type. Always `tunnel` for Tunnels.

    default: tunnel

  - `id: string`

    ID of the Tunnel.

  - `archived_at: string or null`

    RFC 3339 datetime string indicating when the Tunnel was archived, or
    `null` if it is not archived.

    format: date-time

  - `created_at: string`

    RFC 3339 datetime string indicating when the Tunnel was created.

    format: date-time

  - `display_name: string or null`

    Human-readable name for the Tunnel (1–255 characters), or `null` if unset or
    withheld.

  - `domain: string`

    Anthropic-assigned hostname for the Tunnel. MCP server URLs whose host is a
    subdomain of this value are routed through the Tunnel. Globally unique and
    never reused, even after the Tunnel is archived.

  - `workspace_id: string or null`

    ID of the Workspace this Tunnel belongs to. May be `null` for a Tunnel in
    the default Workspace. A Tunnel never moves to another Workspace.
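
Before archiving, the `domain` field can help identify which MCP server URLs depend on the Tunnel. This is a minimal sketch of the subdomain check, assuming that only strict subdomains match (not the bare `domain`) and that hosts compare case-insensitively. The `routes_through_tunnel` helper and the `docs` subdomain are hypothetical.

```bash
# Hypothetical helper: succeed if the URL's host is a subdomain of the domain.
# Expects the domain argument in lowercase.
routes_through_tunnel() {
  url=$1
  domain=$2
  host=${url#*://}       # Drop the scheme.
  host=${host%%/*}       # Drop the path and everything after it.
  host=${host%%\?*}      # Drop a query string that directly follows the host.
  host=${host##*@}       # Drop any user info.
  host=${host%%:*}       # Drop the port.
  host=$(printf '%s' "$host" | tr '[:upper:]' '[:lower:]')

  # Assumption: at least one label must precede the domain.
  case "$host" in
    ?*."$domain") return 0 ;;
    *) return 1 ;;
  esac
}

# The "docs" subdomain is hypothetical.
if routes_through_tunnel 'https://docs.a1b2c3d4.tunnel.anthropic.com/mcp' \
    'a1b2c3d4.tunnel.anthropic.com'; then
  echo 'routed through the tunnel'
fi
```

Requiring a dot before the domain keeps a host such as `xa1b2c3d4.tunnel.anthropic.com` from matching on a shared suffix alone.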

## Errors

Any method can also return the general [HTTP errors](https://platform.claude.com/docs/en/api/errors?sdk=http).

Each code below is the value of `error.details.error_code` in the response body.

- `sandbox_egress_restricted` (HTTP status 403)

  The request came from a Claude sandbox with restricted network access, and such sandboxes cannot call this endpoint. Send the request from outside the sandbox, or from a sandbox with unrestricted network access.
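
A client can use the error code to tell this case apart from other 403 responses. The sketch below assumes that `error_code` appears once in the body, with its value on the same line. The `explain_error` helper is hypothetical, and the sample body is reduced to the documented `error.details.error_code` path.

```bash
# Hypothetical helper: describe a failure from its HTTP status and body.
explain_error() {
  status=$1
  body=$2
  # Assumption: the key and its string value share a line in the body.
  code=$(printf '%s\n' "$body" |
    sed -n 's/.*"error_code"[[:space:]]*:[[:space:]]*"\([^"]*\)".*/\1/p' |
    head -n 1)

  if [ "$status" = 403 ] && [ "$code" = sandbox_egress_restricted ]; then
    echo 'Resend from outside the restricted sandbox.'
  else
    echo "HTTP $status (error_code: ${code:-none})"
  fi
}

# Illustrative body containing only the documented path.
explain_error 403 '{"error":{"details":{"error_code":"sandbox_egress_restricted"}}}'
```

The `sed` match avoids extra dependencies. Where `jq` is available, `jq -r '.error.details.error_code // empty'` reads the exact path instead.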

## Example

```bash
# Requires TUNNEL_ID and ANTHROPIC_API_KEY to be set. The request has no body.
curl "https://api.anthropic.com/v1/organizations/tunnels/$TUNNEL_ID/archive" \
    -X POST \
    -H 'Content-Length: 0' \
    -H 'anthropic-version: 2026-10-21' \
    -H 'anthropic-beta: mcp-tunnels-2026-05-19' \
    -H "Authorization: Bearer $ANTHROPIC_API_KEY"
```

### Response (200)

```json
{
  "id": "tnl_01Hx9Kp2RtQvMn3sWbYdLcF8",
  "archived_at": "2024-11-01T23:59:27.427722Z",
  "created_at": "2024-10-30T23:58:27.427722Z",
  "display_name": "Production",
  "domain": "a1b2c3d4.tunnel.anthropic.com",
  "type": "tunnel",
  "workspace_id": "wrkspc_01AbCdEfGhJkLmNpQrStUvWx"
}
```
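
A non-null `archived_at` in the response confirms that the Tunnel is archived. Here is a minimal sketch of that check, assuming the key and its value appear on the same line. The `is_archived` helper is hypothetical.

```bash
# Hypothetical helper: read a tunnel object on stdin and succeed if
# archived_at holds a string rather than null.
# Assumption: the key and its value share a line.
is_archived() {
  grep -Eq '"archived_at"[[:space:]]*:[[:space:]]*"'
}

# Two fields taken from the example response.
response='{"id": "tnl_01Hx9Kp2RtQvMn3sWbYdLcF8", "archived_at": "2024-11-01T23:59:27.427722Z"}'
if printf '%s\n' "$response" | is_archived; then
  echo 'archived'
fi
```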