---
title: Archive Tunnel Certificate
url: https://platform.claude.com/docs/en/api/beta/tunnels/certificates/archive
---

# Archive Tunnel Certificate

**POST** `/v1/tunnels/{tunnel_id}/certificates/{certificate_id}/archive`

The Tunnels API is in research preview. It requires the `anthropic-beta: mcp-tunnels-2026-06-22` header and may change without a deprecation period. It supersedes the Admin API endpoints at `/v1/organizations/tunnels`, which remain available during a migration window.

Archives a tunnel certificate, removing it from the set of certificates Anthropic trusts for the tunnel. The certificate record is retained. Archiving the last non-archived certificate is permitted, but the tunnel then rejects MCP traffic until a new certificate is added.
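
Because the API permits archiving the last trusted certificate, a client may want its own check first. The following is a minimal sketch, assuming you already have each certificate's `id` and `archived_at` values on hand. The `remaining_after_archive` helper, its line-based input format, and the sample IDs are hypothetical and not part of the API.

```bash
# Hypothetical helper. Assumed input on stdin: one "<id> <archived_at>" pair
# per line, with the literal "null" for a certificate that is not archived.
# Prints how many non-archived certificates would remain after archiving $1.
remaining_after_archive() {
  count=0
  while read -r id archived_at; do
    if [ "$archived_at" = "null" ] && [ "$id" != "$1" ]; then
      count=$((count + 1))
    fi
  done
  echo "$count"
}

# Hypothetical sample data: one trusted certificate, one already archived.
certs='tcrt_old null
tcrt_retired 2019-12-27T18:11:19.117Z'

remaining=$(printf '%s\n' "$certs" | remaining_after_archive tcrt_old)
if [ "$remaining" -eq 0 ]; then
  echo "warning: the tunnel would reject MCP traffic until a new certificate is added"
fi
```

This sketch looks only at `archived_at` and ignores `expires_at`. When rotating certificates, adding the new one before archiving the old one keeps the count above zero.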

## Path parameters

- `tunnel_id: string`

  ID of the tunnel (`tnl_...`).

- `certificate_id: string`

  ID of the certificate to archive (`tcrt_...`).
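
The two IDs have distinct prefixes, so swapped arguments can be caught before a request is sent. This is a minimal sketch that checks only the prefixes listed above. The `archive_path` helper and the sample IDs are hypothetical.

```bash
# Hypothetical helper: checks the ID prefixes, then prints the request path.
# Usage: archive_path <tunnel_id> <certificate_id>
archive_path() {
  case "$1" in
    tnl_?*) ;;
    *) echo "tunnel_id must start with tnl_" >&2; return 1 ;;
  esac
  case "$2" in
    tcrt_?*) ;;
    *) echo "certificate_id must start with tcrt_" >&2; return 1 ;;
  esac
  printf '/v1/tunnels/%s/certificates/%s/archive\n' "$1" "$2"
}

# Hypothetical sample IDs.
archive_path tnl_example tcrt_example
# prints /v1/tunnels/tnl_example/certificates/tcrt_example/archive
```

A passing prefix check does not mean the IDs exist or that the certificate belongs to the tunnel.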

## Headers

- `"anthropic-version": optional string`

  The version of the Claude API you want to use.

  Read more about [versioning and our version history](https://platform.claude.com/docs/en/api/versioning?sdk=http).

- `"anthropic-beta": optional array of AnthropicBeta`

  This endpoint is in beta: although the header is typed as optional, requests to this endpoint must include `mcp-tunnels-2026-06-22` in it.

  - `string`

  - `"computer-use-2024-10-22"`

  - `"computer-use-2025-01-24"`

  - `"output-128k-2025-02-19"`

  - `"mcp-client-2025-04-04"`

  - `"mcp-client-2025-11-20"`

  - `"dev-full-thinking-2025-05-14"`

  - `"interleaved-thinking-2025-05-14"`

  - `"code-execution-2025-05-22"`

  - `"context-1m-2025-08-07"`

  - `"context-management-2025-06-27"`

  - `"model-context-window-exceeded-2025-08-26"`

  - `"fast-mode-2026-02-01"`

  - `"output-300k-2026-03-24"`

  - `"user-profiles-2026-03-24"`

  - `"user-profiles-2026-08-18"`

  - `"user-profiles-2026-09-04"`

  - `"advisor-tool-2026-03-01"`

  - `"managed-agents-2026-04-01"`

  - `"dreaming-2026-04-21"`

  - `"thinking-token-count-2026-05-13"`

  - `"server-side-fallback-2026-06-01"`

  - `"server-side-fallback-2026-07-01"`

  - `"fallback-credit-2026-06-01"`

  - `"fallback-credit-2026-07-01"`

  - `"agent-memory-2026-07-22"`

  - `"mid-conversation-tool-changes-2026-07-01"`

  - `"compact-2026-01-12"`

  - `"computer-use-2025-11-24"`

  - `"mcp-tunnels-2026-06-22"`

  - `"structured-outputs-2025-11-13"`

  - `"task-budgets-2026-03-13"`

  - `"thinking-display-updates-2026-08-18"`

  - `"mid-conversation-output-config-2026-07-01"`

  - `"thinking-binding-controls-2026-08-01"`

  - `"mid-conversation-system-clear-at-2026-08-21"`

  - `"compact-2026-09-04"`

  - `"inline-tools-2026-09-15"`

  - `"mcp-client-2026-09-15"`

  - `"ce-plugins-2026-09-01"`

  - `"spend-limit-reads-2026-09-26"`

  - `"telemetry-destinations-2026-08-11"`

  - `"webhooks-2026-10-07"`

  - `"admin-user-sign-out-2026-10-08"`

  - `"message-threads-2026-08-12"`

  - `"analytics-usage-cost-2026-08-24"`

  - `"experimental-claude-tag-2026-10-21"`

  - `"admin-ip-allowlist-2026-10-22"`

  - `"ce-claude-code-managed-settings-2026-10-06"`

  - `"ce-connectors-2026-09-16"`

  - `"ce-project-tags-2026-10-09"`

  - `"efs-2026-10-01"`

  - `"google-managed-data-controls-2026-09-01"`

  - `"mcp-client-2026-11-21"`

  - `"platform-efs-attestation-2026-11-05"`

  - `"resumption-2026-10-08"`

  - `"thinking-display-titles-2026-12-01"`

  - `"user-profiles-billing-2026-10-01"`

- `"anthropic-workspace-id": optional string`

  Optional header to select the Workspace for this request. The value is a Workspace ID (for example, `wrkspc_011CZkZaBF1tNoB5wlCeusgy`).

  This header is needed only for credentials that can act on more than one Workspace. A credential that belongs to a specific Workspace may omit it; if sent, it must match that Workspace.
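
The header rules above can be sketched as a small function that always sends the beta value and adds the Workspace header only when an ID is given. This is a minimal sketch: the `tunnel_headers` helper is hypothetical, and the `anthropic-version` value is copied from the Example section.

```bash
# Hypothetical helper: prints one request header per line.
# Usage: tunnel_headers [workspace_id]
tunnel_headers() {
  echo 'anthropic-version: 2026-10-21'
  # Required by this endpoint.
  echo 'anthropic-beta: mcp-tunnels-2026-06-22'
  # Printed only when a non-empty Workspace ID is passed.
  if [ -n "${1:-}" ]; then
    echo "anthropic-workspace-id: $1"
  fi
}

# Credential that can act on more than one Workspace: select one explicitly.
tunnel_headers wrkspc_011CZkZaBF1tNoB5wlCeusgy
```

curl 7.55.0 and later can read headers from standard input with `-H @-`, so this output can be piped into a request. Authentication is not included here and still has to be sent separately.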

## Returns

- `BetaTunnelCertificate object`

  A CA certificate attached to a tunnel.

  - `type: "tunnel_certificate"`

  - `id: string`

    Unique identifier for the certificate, prefixed with `tcrt_`.

  - `archived_at: string or null`

    RFC 3339 datetime string indicating when the certificate was archived, or `null` if it is still in the trusted set.

    format: date-time

  - `created_at: string`

    RFC 3339 datetime string indicating when the certificate was registered.

    format: date-time

  - `expires_at: string or null`

    RFC 3339 datetime string indicating when the certificate expires, or `null` if it does not expire.

    format: date-time

  - `fingerprint: string`

    Lowercase hex SHA-256 fingerprint of the certificate's DER encoding.

  - `tunnel_id: string`

    ID of the tunnel the certificate is registered against.
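
The `fingerprint` field can be used to match a certificate record to a local file. A PEM certificate is the base64 form of its DER encoding, so decoding the body and hashing it should give the same value. This is a minimal sketch, assuming GNU coreutils and input that contains exactly one certificate. The `pem_fingerprint` helper is hypothetical, and the sample input is a stand-in rather than a real certificate.

```bash
# Hypothetical helper. Assumes a single PEM certificate on stdin.
# Prints the lowercase hex SHA-256 of the decoded (DER) bytes.
pem_fingerprint() {
  sed -n '/^-----BEGIN CERTIFICATE-----/,/^-----END CERTIFICATE-----/{/^-----/!p;}' |
    tr -d '\r' |
    base64 -d |
    sha256sum |
    cut -d ' ' -f 1
}

# Stand-in input, not a real certificate: "YWJj" decodes to the bytes "abc".
printf '%s\n' '-----BEGIN CERTIFICATE-----' 'YWJj' '-----END CERTIFICATE-----' |
  pem_fingerprint
# prints ba7816bf8f01cfea414140de5dae2223b00361a396177a9cb410ff61f20015ad
```

For a real file, run `pem_fingerprint < ca.pem` (a hypothetical filename) and compare the output with `fingerprint`. Hashing the PEM text directly gives a different value, because the fingerprint covers the DER bytes.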

## Example

```bash
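# Requires TUNNEL_ID (tnl_...), CERTIFICATE_ID (tcrt_...), and ANTHROPIC_API_KEY
# to be set. The request has no body, so Content-Length is 0.
curl "https://api.anthropic.com/v1/tunnels/$TUNNEL_ID/certificates/$CERTIFICATE_ID/archive" \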
    -X POST \
    -H 'Content-Length: 0' \
    -H 'anthropic-version: 2026-10-21' \
    -H 'anthropic-beta: mcp-tunnels-2026-06-22' \
    -H "Authorization: Bearer $ANTHROPIC_API_KEY"
```

### Response (200)

```json
{
  "id": "id",
  "archived_at": "2019-12-27T18:11:19.117Z",
  "created_at": "2019-12-27T18:11:19.117Z",
  "expires_at": "2019-12-27T18:11:19.117Z",
  "fingerprint": "fingerprint",
  "tunnel_id": "tunnel_id",
  "type": "tunnel_certificate"
}
```
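
Since the record is retained, `archived_at` is the field that distinguishes an archived certificate from a trusted one. The following is a minimal sketch of checking it in a response body, assuming the body holds a single certificate object. The `is_archived` helper and the shortened sample response are hypothetical.

```bash
# Hypothetical helper. Assumes one certificate object as JSON on stdin.
# Succeeds when archived_at is a string; fails when it is null or missing.
is_archived() {
  grep -Eq '"archived_at"[[:space:]]*:[[:space:]]*"'
}

# Hypothetical response, shortened to two fields.
response='{"id": "tcrt_example", "archived_at": "2019-12-27T18:11:19.117Z"}'

if printf '%s\n' "$response" | is_archived; then
  echo "archived"
else
  echo "not archived"
fi
# prints archived
```

Pattern matching keeps the sketch free of extra dependencies; a JSON parser such as `jq` is a more robust choice for production scripts.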