---
title: Archive Tunnel Certificate
url: https://platform.claude.com/docs/en/api/beta/organization/mcp_tunnels/tunnel_certificates/archive
---

# Archive Tunnel Certificate

**POST** `/v1/organizations/tunnels/{tunnel_id}/certificates/{certificate_id}/archive`

**Deprecated.** This Admin API endpoint is superseded by `/v1/tunnels` on the Claude API and will be removed after a migration window. New integrations should use [`/v1/tunnels`](https://platform.claude.com/docs/en/api/beta/tunnels?sdk=http) with the `anthropic-beta: mcp-tunnels-2026-06-22` header and a Workload Identity Federation (WIF) token carrying the `workspace:manage_tunnels` scope. Existing integrations that use the `anthropic-beta: mcp-tunnels-2026-05-19` header and the `org:manage_tunnels` scope continue to work during the migration window.

Archive a certificate, removing it from the set Anthropic trusts for this tunnel.

The certificate record is retained, not deleted. Archiving the last non-archived
certificate is permitted, but the tunnel then rejects MCP traffic until a new
certificate is added.
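
Because the API does not stop you from archiving the last certificate, a client may want its own guard. Here is a minimal sketch, assuming you already have the tunnel's certificates as `<certificate_id> <archived_at>` lines. That input format, the helper name `other_active_certificate_exists`, and the IDs `tcrt_old` and `tcrt_new` are hypothetical.

```bash
# Hypothetical helper. Reads "<certificate_id> <archived_at>" lines on stdin
# (assumed format; "null" means not archived) and succeeds only if some
# certificate other than $1 is still non-archived.
other_active_certificate_exists() {
  awk -v target="$1" '
    $1 != target && $2 == "null" { found = 1 }
    END { exit !found }
  '
}

# Made-up certificate list for illustration.
certificates='tcrt_old null
tcrt_new null'

if printf '%s\n' "$certificates" | other_active_certificate_exists tcrt_old; then
  echo "another certificate remains; archiving tcrt_old leaves the trusted set non-empty"
else
  echo "tcrt_old is the last non-archived certificate; add a new one first" >&2
fi
```

The check looks only at `archived_at`. A stricter guard would also compare `expires_at` against the current time.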

## Path parameters

- `tunnel_id: string`

  ID of the Tunnel.

- `certificate_id: string`

  ID of the Tunnel Certificate.
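
Both parameters are substituted into the request path. The sketch below builds the URL and refuses empty values, assuming the IDs need no percent-encoding (true of the sample IDs on this page). The helper name `archive_url` is hypothetical.

```bash
# Hypothetical helper. Prints the archive URL for tunnel $1 and certificate $2.
# Assumption: the IDs contain only URL-safe characters.
archive_url() {
  if [ -z "${1:-}" ] || [ -z "${2:-}" ]; then
    echo "usage: archive_url TUNNEL_ID CERTIFICATE_ID" >&2
    return 2
  fi
  printf 'https://api.anthropic.com/v1/organizations/tunnels/%s/certificates/%s/archive\n' "$1" "$2"
}

# Sample IDs taken from the example response on this page.
archive_url tnl_01Hx9Kp2RtQvMn3sWbYdLcF8 tcrt_01JmWq4ZxnBvR7tKpY2sLdH9
```

Rejecting empty arguments avoids sending a malformed path such as `/tunnels//certificates/` when a shell variable is unset.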

## Headers

- `"anthropic-version": optional string`

  The version of the Claude API you want to use.

  See [versioning and version history](https://platform.claude.com/docs/en/api/versioning?sdk=http) for details.

- `"anthropic-beta": array of AnthropicBeta`

  This endpoint is in beta: requests must send `mcp-tunnels-2026-05-19` in this header. That value is not among the named constants below; it is passed as a plain `string`.

  - `string`

  - `"computer-use-2024-10-22"`

  - `"computer-use-2025-01-24"`

  - `"output-128k-2025-02-19"`

  - `"mcp-client-2025-04-04"`

  - `"mcp-client-2025-11-20"`

  - `"dev-full-thinking-2025-05-14"`

  - `"interleaved-thinking-2025-05-14"`

  - `"code-execution-2025-05-22"`

  - `"context-1m-2025-08-07"`

  - `"context-management-2025-06-27"`

  - `"model-context-window-exceeded-2025-08-26"`

  - `"fast-mode-2026-02-01"`

  - `"output-300k-2026-03-24"`

  - `"user-profiles-2026-03-24"`

  - `"user-profiles-2026-08-18"`

  - `"user-profiles-2026-09-04"`

  - `"advisor-tool-2026-03-01"`

  - `"managed-agents-2026-04-01"`

  - `"dreaming-2026-04-21"`

  - `"thinking-token-count-2026-05-13"`

  - `"server-side-fallback-2026-06-01"`

  - `"server-side-fallback-2026-07-01"`

  - `"fallback-credit-2026-06-01"`

  - `"fallback-credit-2026-07-01"`

  - `"agent-memory-2026-07-22"`

  - `"mid-conversation-tool-changes-2026-07-01"`

  - `"compact-2026-01-12"`

  - `"computer-use-2025-11-24"`

  - `"mcp-tunnels-2026-06-22"`

  - `"structured-outputs-2025-11-13"`

  - `"task-budgets-2026-03-13"`

  - `"thinking-display-updates-2026-08-18"`

  - `"mid-conversation-output-config-2026-07-01"`

  - `"thinking-binding-controls-2026-08-01"`

  - `"mid-conversation-system-clear-at-2026-08-21"`

  - `"compact-2026-09-04"`

  - `"inline-tools-2026-09-15"`

  - `"mcp-client-2026-09-15"`

  - `"ce-plugins-2026-09-01"`

  - `"spend-limit-reads-2026-09-26"`

  - `"telemetry-destinations-2026-08-11"`

  - `"webhooks-2026-10-07"`

  - `"admin-user-sign-out-2026-10-08"`

  - `"message-threads-2026-08-12"`

  - `"analytics-usage-cost-2026-08-24"`

  - `"experimental-claude-tag-2026-10-21"`

  - `"admin-ip-allowlist-2026-10-22"`

  - `"ce-claude-code-managed-settings-2026-10-06"`

  - `"ce-connectors-2026-09-16"`

  - `"ce-project-tags-2026-10-09"`

  - `"efs-2026-10-01"`

  - `"google-managed-data-controls-2026-09-01"`

  - `"mcp-client-2026-11-21"`

  - `"platform-efs-attestation-2026-11-05"`

  - `"resumption-2026-10-08"`

  - `"thinking-display-titles-2026-12-01"`

  - `"user-profiles-billing-2026-10-01"`
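
Since `anthropic-beta` is an array, the required value may need to travel alongside others. A minimal sketch, assuming multiple values are sent as one comma-separated header; the helper name `beta_header` is hypothetical.

```bash
# Hypothetical helper. Prints the anthropic-beta header line with the value
# this endpoint requires first, followed by any extra values passed as arguments.
# Assumption: array values are joined with commas in a single header.
beta_header() {
  value='mcp-tunnels-2026-05-19'
  for beta in "$@"; do
    value="$value,$beta"
  done
  printf 'anthropic-beta: %s\n' "$value"
}

beta_header
# prints: anthropic-beta: mcp-tunnels-2026-05-19
```

The output can be passed to curl as `-H "$(beta_header)"`.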

## Returns

- `BetaOrganizationTunnelCertificate object`

  - `type: "tunnel_certificate"`

    Object type. Always `tunnel_certificate` for Tunnel Certificates.

    default: tunnel_certificate

  - `id: string`

    ID of the Tunnel Certificate.

  - `archived_at: string or null`

    RFC 3339 datetime string indicating when the certificate was archived, or
    `null` if it is not archived.

    format: date-time

  - `created_at: string`

    RFC 3339 datetime string indicating when the certificate was registered.

    format: date-time

  - `expires_at: string or null`

    RFC 3339 datetime string indicating when the certificate expires, or
    `null` if it does not expire.

    format: date-time

  - `fingerprint: string`

    The certificate's SHA-256 fingerprint, as a lowercase hex string.

  - `tunnel_id: string`

    ID of the Tunnel this certificate is registered against.
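
The `fingerprint` field lets you confirm which local certificate a record refers to. This sketch computes a comparable value from a PEM file, assuming the fingerprint is taken over the certificate's DER bytes (the usual convention, though this page does not say so) and that GNU coreutils `base64` and `sha256sum` are available. The helper name `cert_fingerprint` is hypothetical.

```bash
# Hypothetical helper. Prints the lowercase hex SHA-256 of the first
# certificate in PEM file $1.
# Assumption: the API hashes the DER encoding, which is the base64-decoded
# body between the BEGIN and END markers.
cert_fingerprint() {
  awk '
    /-----END CERTIFICATE-----/   { exit }
    body                          { print }
    /-----BEGIN CERTIFICATE-----/ { body = 1 }
  ' "$1" | tr -d '\r' | base64 -d | sha256sum | cut -d ' ' -f 1
}
```

Comparing `cert_fingerprint cert.pem` (a placeholder file name) with the returned `fingerprint` is then a plain string comparison, since both are lowercase hex without separators.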

## Errors

In addition to the codes listed here, this endpoint can return any of the general [HTTP errors](https://platform.claude.com/docs/en/api/errors?sdk=http).

Each code below is the value of `error.details.error_code` in the response body.

- `sandbox_egress_restricted` (HTTP status 403)

  The request came from a Claude sandbox with restricted network access, and such sandboxes may not call this endpoint. Send the request from outside the sandbox, or from a sandbox with unrestricted network access.
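
To tell this case apart from other 403 responses, branch on the error code as well as the status. A minimal sketch, assuming `error_code` appears only once in the body; the helper name `describe_archive_failure` is hypothetical, and the sample body is trimmed to the one documented field.

```bash
# Hypothetical helper. $1 is the HTTP status, $2 is the response body.
# Assumption: "error_code" occurs once, so a text match is enough to find it.
describe_archive_failure() {
  code=$(printf '%s\n' "$2" |
    sed -n 's/.*"error_code"[[:space:]]*:[[:space:]]*"\([^"]*\)".*/\1/p')
  if [ "$1" = "403" ] && [ "$code" = "sandbox_egress_restricted" ]; then
    echo "blocked by sandbox network restrictions; resend from an unrestricted environment"
  else
    echo "HTTP $1 (${code:-no error_code})"
  fi
}

# Illustrative body containing only error.details.error_code.
describe_archive_failure 403 '{"error":{"details":{"error_code":"sandbox_egress_restricted"}}}'
```

The `sed` match keeps the sketch free of dependencies. A JSON parser, for example `jq -r '.error.details.error_code'`, is the more robust choice where one is available.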

## Example

```bash
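# Requires TUNNEL_ID, CERTIFICATE_ID, and ANTHROPIC_API_KEY to be set.
# The request has no body, hence Content-Length: 0.
curl "https://api.anthropic.com/v1/organizations/tunnels/$TUNNEL_ID/certificates/$CERTIFICATE_ID/archive" \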
    -X POST \
    -H 'Content-Length: 0' \
    -H 'anthropic-version: 2026-10-21' \
    -H 'anthropic-beta: mcp-tunnels-2026-05-19' \
    -H "Authorization: Bearer $ANTHROPIC_API_KEY"
```

### Response (200)

```json
{
  "id": "tcrt_01JmWq4ZxnBvR7tKpY2sLdH9",
  "archived_at": "2024-11-01T23:59:27.427722Z",
  "created_at": "2024-10-30T23:58:27.427722Z",
  "expires_at": "2024-10-30T23:58:27.427722Z",
  "fingerprint": "9f86d081884c7d659a2feaa0c55ad015a3bf4f1b2b0b822cd15d6c15b0f00a08",
  "tunnel_id": "tnl_01Hx9Kp2RtQvMn3sWbYdLcF8",
  "type": "tunnel_certificate"
}
```
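
In a script, it may help to confirm the result rather than trust the exit status alone. The sketch below wraps the example request and succeeds only when the response carries a non-null `archived_at`. The function name `archive_certificate` is hypothetical, and it assumes `archived_at` appears once in the body.

```bash
# Hypothetical wrapper. Archives certificate $2 on tunnel $1 and prints the
# archive timestamp. Reads the credential from ANTHROPIC_API_KEY.
archive_certificate() {
  # --fail makes curl exit non-zero on HTTP 400 and above.
  response=$(curl --silent --show-error --fail \
    "https://api.anthropic.com/v1/organizations/tunnels/$1/certificates/$2/archive" \
    -X POST \
    -H 'Content-Length: 0' \
    -H 'anthropic-version: 2026-10-21' \
    -H 'anthropic-beta: mcp-tunnels-2026-05-19' \
    -H "Authorization: Bearer $ANTHROPIC_API_KEY") || return 1

  # Assumption: "archived_at" occurs once. The pattern matches only a quoted
  # value, so a null archived_at yields an empty string.
  archived_at=$(printf '%s\n' "$response" |
    sed -n 's/.*"archived_at"[[:space:]]*:[[:space:]]*"\([^"]*\)".*/\1/p')

  if [ -z "$archived_at" ]; then
    echo "certificate $2 is not reported as archived" >&2
    return 1
  fi
  printf '%s\n' "$archived_at"
}
```

Call it as `archive_certificate "$TUNNEL_ID" "$CERTIFICATE_ID"`. Note that `--fail` discards the error body, so drop that flag if you need to read `error.details.error_code`.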