---
title: Archive Workspace
url: https://platform.claude.com/docs/en/api/beta/organization/workspaces/archive
---

# Archive Workspace

**POST** `/v1/organizations/workspaces/{workspace_id}/archive`

Archives the Workspace identified by `workspace_id` and returns the archived Workspace.

## Path parameters

- `workspace_id: string`

  ID of the Workspace to archive.

## Headers

- `"anthropic-version": optional string`

  The version of the Claude API you want to use.

  Read more about [versioning and our version history](https://platform.claude.com/docs/en/api/versioning?sdk=http).

- `"anthropic-beta": optional array of AnthropicBeta`

  Send `efs-2026-10-01` in this header to use this endpoint's beta features: additional parameters, accepted values, and response fields.

  - `string`

  - `"computer-use-2024-10-22"`

  - `"computer-use-2025-01-24"`

  - `"output-128k-2025-02-19"`

  - `"mcp-client-2025-04-04"`

  - `"mcp-client-2025-11-20"`

  - `"dev-full-thinking-2025-05-14"`

  - `"interleaved-thinking-2025-05-14"`

  - `"code-execution-2025-05-22"`

  - `"context-1m-2025-08-07"`

  - `"context-management-2025-06-27"`

  - `"model-context-window-exceeded-2025-08-26"`

  - `"fast-mode-2026-02-01"`

  - `"output-300k-2026-03-24"`

  - `"user-profiles-2026-03-24"`

  - `"user-profiles-2026-08-18"`

  - `"user-profiles-2026-09-04"`

  - `"advisor-tool-2026-03-01"`

  - `"managed-agents-2026-04-01"`

  - `"dreaming-2026-04-21"`

  - `"thinking-token-count-2026-05-13"`

  - `"server-side-fallback-2026-06-01"`

  - `"server-side-fallback-2026-07-01"`

  - `"fallback-credit-2026-06-01"`

  - `"fallback-credit-2026-07-01"`

  - `"agent-memory-2026-07-22"`

  - `"mid-conversation-tool-changes-2026-07-01"`

  - `"compact-2026-01-12"`

  - `"computer-use-2025-11-24"`

  - `"mcp-tunnels-2026-06-22"`

  - `"structured-outputs-2025-11-13"`

  - `"task-budgets-2026-03-13"`

  - `"thinking-display-updates-2026-08-18"`

  - `"mid-conversation-output-config-2026-07-01"`

  - `"thinking-binding-controls-2026-08-01"`

  - `"mid-conversation-system-clear-at-2026-08-21"`

  - `"compact-2026-09-04"`

  - `"inline-tools-2026-09-15"`

  - `"mcp-client-2026-09-15"`

  - `"ce-plugins-2026-09-01"`

  - `"spend-limit-reads-2026-09-26"`

  - `"telemetry-destinations-2026-08-11"`

  - `"webhooks-2026-10-07"`

  - `"admin-user-sign-out-2026-10-08"`

  - `"message-threads-2026-08-12"`

  - `"analytics-usage-cost-2026-08-24"`

  - `"experimental-claude-tag-2026-10-21"`

  - `"admin-ip-allowlist-2026-10-22"`

  - `"ce-claude-code-managed-settings-2026-10-06"`

  - `"ce-connectors-2026-09-16"`

  - `"ce-project-tags-2026-10-09"`

  - `"efs-2026-10-01"`

  - `"google-managed-data-controls-2026-09-01"`

  - `"mcp-client-2026-11-21"`

  - `"platform-efs-attestation-2026-11-05"`

  - `"resumption-2026-10-08"`

  - `"thinking-display-titles-2026-12-01"`

  - `"user-profiles-billing-2026-10-01"`
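
Because `anthropic-beta` takes an array, a script may need to turn a list of names into one header. The following is a minimal sketch that assumes multiple values are sent as a single comma-separated list. The `beta_header` function is a hypothetical helper, not part of the API.

```bash
# Hypothetical helper: print an anthropic-beta header for one or more beta names.
# Assumption: multiple values go in one comma-separated header value.
beta_header() {
  local IFS=,  # "$*" joins the arguments with the first character of IFS
  printf 'anthropic-beta: %s\n' "$*"
}

beta_header efs-2026-10-01
# anthropic-beta: efs-2026-10-01
```

You can pass the result to `curl` as `-H "$(beta_header efs-2026-10-01)"`.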

## Returns

- `BetaWorkspace object`

  - `type: "workspace"`

    Object type.

    For Workspaces, this is always `"workspace"`.

    default: workspace

  - `id: string`

    ID of the Workspace.

  - `archived_at: string or null`

    RFC 3339 datetime string indicating when the Workspace was archived, or `null` if the Workspace is not archived.

    format: date-time

  - `compartment_id: string`

    Identifier for this Workspace's encryption compartment.

    When you configure an AWS KMS customer-managed encryption key (CMEK) that isn't
    bound to a user profile, reference this value in your KMS key-policy condition so
    the key is scoped to this compartment. On GCP and Azure, Anthropic enforces the
    compartment binding automatically, so you do not need to reference this value in
    your key configuration.

    See the CMEK integration guide for the required key configuration. Unless your
    organization is on Claude Platform on AWS, that configuration includes a separate
    value used during key validation. Claude Platform on AWS has no separate
    validation value: your organization's own key is validated against this
    Workspace's `compartment_id` when the key is attached. If the key policy uses the
    compartment condition, add this value to the policy before attaching the key.

  - `created_at: string`

    RFC 3339 datetime string indicating when the Workspace was created.

    format: date-time

  - `data_residency: BetaDataResidency`

    Data residency configuration.

    - `allowed_inference_geos: array of BetaAllowedInferenceGeo or "unrestricted"`

      Permitted inference geo values. `"unrestricted"` means all geos are allowed.

      - `Geos = array of BetaAllowedInferenceGeo`

        - `"global"`

        - `"us"`

      - `"unrestricted"`

    - `default_inference_geo: "global" or "us"`

      Default inference geo, applied when a request does not specify one.

      - `"global"`

      - `"us"`

    - `workspace_geo: "us"`

      Geographic region where Workspace data is stored. Immutable after creation.

  - `display_color: string`

    Hex color code representing the Workspace in the Anthropic Console.

  - `external_key_id: string or null`

    ID of the customer-managed encryption key (CMEK) configuration to use for this
    Workspace. Setting this field requires CMEK to be enabled for your
    organization. When set, data stored for this Workspace is encrypted with the
    referenced key. Create key configurations with the External Keys API.

    On Claude Platform on AWS, the value for an AWS KMS key is the key's ARN, and your
    organization's own key must be a single-Region key in the same Region as the
    Workspace. If that key is outside the Workspace's AWS account, it can be attached
    only by updating an active Workspace. On that platform, the key is validated
    against this Workspace when it is attached, so a key-policy problem is reported
    as an error on the request that attaches it.

    This field is write-once: after a key is attached to a Workspace, it cannot be
    detached or replaced. To rotate key material, rotate the underlying key in your
    cloud KMS; the `external_key_id` stays the same.

  - `name: string`

    Name of the Workspace.

  - `tags: map[string]`

    User-defined tags as string key-value pairs. Keys may not begin with `anthropic`.

  - `user_profile_id: string or null`

    ID of the user profile attached to the Workspace, or `null` if it has none. Every inference request through a Workspace that has a user profile must name that profile.

  - `inference_data_privacy: optional BetaInferenceDataPrivacy`

    Where the Workspace's retained inference data and transcript copies go, and whether Anthropic's human review applies. The API returns this object only if you send `efs-2026-10-01` in the `anthropic-beta` header. The object includes `safeguards_storage` even if your organization doesn't have External Storage enabled. Each of the object's other fields appears only if the corresponding feature is enabled.

    - `human_review: optional BetaAnthropicHumanReview`

      The Workspace's human review setting. Human review is off only while this setting is `disabled` and Anthropic's approval remains in effect.

      - `type: "disabled" or "enabled"`

        - `"disabled"`

        - `"enabled"`

    - `safeguards_storage: optional BetaStorageMember`

      Destination for the data that Anthropic's safeguards systems retain for the Workspace. `external` sends it to the External Storage that `external_storage_id` names. `internal` means no External Storage: the data goes to Anthropic's storage or, on a cloud provider's platform, to that provider's storage. `none` means that the organization's zero data retention applies, even if External Storage is still attached. A recent change may not have taken effect yet.

      - `BetaInternalStorage object`

        No External Storage for this purpose.

        - `type: "internal"`

          default: internal

      - `BetaExternalStorageMember object`

        The organization's External Storage that `external_storage_id` names.

        - `type: "external"`

          default: external

        - `external_storage_id: string`

          The External Storage ID, which starts with `estrg_`. Through Claude Platform on AWS, storage whose `provider_config.type` is `aws` has its bucket ARN as its ID instead: `arn:<partition>:s3:::<bucket_name>`, where `<partition>` is the partition of the bucket's region.

      - `BetaNoStorage object`

        The organization's zero data retention applies. For `safeguards_storage` only.

        - `type: "none"`

          default: none

    - `transcripts_storage: optional BetaStorageMember`

      Where copies of the Workspace's transcripts and its cases (Anthropic's safety findings about those transcripts) go. `external` sends them to the External Storage that `external_storage_id` names. `internal` means no External Storage, so no copies are made. A recent change may not have taken effect yet.
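
The `safeguards_storage` object has three variants, and the external variant has two ID formats. The following sketch shows one way to branch on them. It assumes you have already extracted `type` and `external_storage_id` from the response. The `describe_safeguards_storage` function, its output strings, and the bucket name are hypothetical.

```bash
# Hypothetical helper: describe a safeguards_storage value.
# Arguments: the object's type, and external_storage_id when type is "external".
describe_safeguards_storage() {
  local type="$1" storage_id="${2:-}"
  case "$type" in
    internal) echo "Anthropic or cloud provider storage" ;;
    none)     echo "zero data retention" ;;
    external)
      case "$storage_id" in
        estrg_*)      echo "External Storage $storage_id" ;;
        # Bucket ARN form: keep only the text after the ":::" separator.
        arn:*:s3:::*) echo "S3 bucket ${storage_id##*:::}" ;;
        *)            echo "unrecognized storage ID: $storage_id" >&2; return 1 ;;
      esac
      ;;
    *) echo "unrecognized storage type: $type" >&2; return 1 ;;
  esac
}

# "example-bucket" is a placeholder name.
describe_safeguards_storage external "arn:aws:s3:::example-bucket"
# S3 bucket example-bucket
```

The ARN pattern matches any partition rather than only `aws`, because the partition depends on the bucket's region.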

## Errors

Any method can also return the general [HTTP errors](https://platform.claude.com/docs/en/api/errors?sdk=http).

Each code below is the value of `error.details.error_code` in the response body.

- `sandbox_egress_restricted` (HTTP status 403)

  The request came from a Claude sandbox with restricted network access, and such sandboxes cannot make this request. Send it from outside the sandbox, or from a sandbox with unrestricted network access.

- `storage_attached_during_archive` (HTTP status 409)

  The Workspace was archived, but External Storage was attached to it while the archive was in progress and is still attached. To detach it, archive the Workspace again as a caller with the `data-controls:external-storage:attach` permission.
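
The two error codes call for different follow-up actions, so a caller may want to branch on both the HTTP status and `error.details.error_code`. The following is a minimal sketch that assumes you have already read those two values from the response. The `archive_next_step` function and the labels it prints are hypothetical.

```bash
# Hypothetical helper: map an HTTP status and error.details.error_code to a next step.
archive_next_step() {
  local status="$1" error_code="${2:-}"
  case "$status:$error_code" in
    200:*)
      echo "archived" ;;
    403:sandbox_egress_restricted)
      # The sandbox is the problem, so send the request from somewhere else.
      echo "resend-outside-sandbox" ;;
    409:storage_attached_during_archive)
      # The Workspace is archived; archive again as a caller with
      # data-controls:external-storage:attach to detach the storage.
      echo "rearchive-with-attach-permission" ;;
    *)
      # Anything else falls back to general HTTP error handling.
      echo "general-error" ;;
  esac
}

archive_next_step 409 storage_attached_during_archive
# rearchive-with-attach-permission
```

Matching on the code as well as the status keeps an unrelated 403 or 409 from being mistaken for one of these cases.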

## Example

```bash
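# The anthropic-beta header adds inference_data_privacy to the response.
curl "https://api.anthropic.com/v1/organizations/workspaces/$WORKSPACE_ID/archive" \
    -X POST \
    -H 'Content-Length: 0' \
    -H 'anthropic-version: 2026-10-21' \
    -H 'anthropic-beta: efs-2026-10-01' \
    -H "Authorization: Bearer $ANTHROPIC_API_KEY"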
```

### Response (200)

```json
{
  "id": "wrkspc_01AbCdEfGhJkLmNpQrStUvWx",
  "archived_at": "2024-11-01T23:59:27.427722Z",
  "compartment_id": "f8a7b6c5-4d3e-4f1a-8b9c-0d1e2f3a4b5c",
  "created_at": "2024-10-30T23:58:27.427722Z",
  "data_residency": {
    "allowed_inference_geos": "unrestricted",
    "default_inference_geo": "global",
    "workspace_geo": "us"
  },
  "display_color": "#6C5BB9",
  "external_key_id": "ekey_01SDCCSbTxrXDpWc1phhtcfK",
  "name": "Workspace Name",
  "tags": {
    "env": "prod",
    "team": "platform"
  },
  "type": "workspace",
  "user_profile_id": "uprof_01SDCCSbTxrXDpWc1phhtcfK",
  "inference_data_privacy": {
    "human_review": {
      "type": "disabled"
    },
    "safeguards_storage": {
      "type": "internal"
    },
    "transcripts_storage": {
      "type": "internal"
    }
  }
}
```
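
By default, `curl` exits with status 0 even when the server returns an HTTP error, so a script needs to check the HTTP status itself. The following sketch wraps the request so that it prints the response body and succeeds only on HTTP 200. The `archive_workspace` function is a hypothetical wrapper and assumes `ANTHROPIC_API_KEY` is set.

```bash
# Hypothetical wrapper: archive a Workspace, print the body, and fail unless the status is 200.
# Assumption: ANTHROPIC_API_KEY is set in the environment.
archive_workspace() {
  local workspace_id="$1" nl=$'\n' response status body
  # -w appends the HTTP status code on its own line after the body.
  response="$(curl -sS \
    "https://api.anthropic.com/v1/organizations/workspaces/$workspace_id/archive" \
    -X POST \
    -H 'Content-Length: 0' \
    -H 'anthropic-version: 2026-10-21' \
    -H "Authorization: Bearer $ANTHROPIC_API_KEY" \
    -w '\n%{http_code}')" || return 1
  status="${response##*"$nl"}"  # text after the last newline
  body="${response%"$nl"*}"     # text before the last newline
  printf '%s\n' "$body"
  [ "$status" = "200" ]
}
```

Call it as `archive_workspace "$WORKSPACE_ID"`. The body is printed on failure too, so `error.details.error_code` is still available to the caller.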

## Example (Claude Platform on AWS)

```bash
# curl signs the request with AWS Signature Version 4 using the credentials passed to --user.
curl "https://aws-external-anthropic.$AWS_REGION.api.aws/v1/organizations/workspaces/$WORKSPACE_ID/archive" \
    -X POST \
    -H 'anthropic-version: 2026-10-21' \
    --aws-sigv4 "aws:amz:$AWS_REGION:aws-external-anthropic" \
    --user "$AWS_ACCESS_KEY_ID:$AWS_SECRET_ACCESS_KEY" \
    -H "x-amz-security-token: $AWS_SESSION_TOKEN" \
    -H "anthropic-workspace-id: $ANTHROPIC_AWS_WORKSPACE_ID"
```
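
AWS session tokens accompany temporary credentials only. The following sketch adds the `x-amz-security-token` header only when `AWS_SESSION_TOKEN` is set. The `archive_workspace_aws` function is a hypothetical wrapper around the request above.

```bash
# Hypothetical wrapper for the Claude Platform on AWS request.
archive_workspace_aws() {
  local workspace_id="$1"
  local args=(
    -X POST
    -H 'anthropic-version: 2026-10-21'
    --aws-sigv4 "aws:amz:$AWS_REGION:aws-external-anthropic"
    --user "$AWS_ACCESS_KEY_ID:$AWS_SECRET_ACCESS_KEY"
    -H "anthropic-workspace-id: $ANTHROPIC_AWS_WORKSPACE_ID"
  )
  # Send the session token only when temporary credentials provide one.
  if [ -n "${AWS_SESSION_TOKEN:-}" ]; then
    args+=(-H "x-amz-security-token: $AWS_SESSION_TOKEN")
  fi
  curl "https://aws-external-anthropic.$AWS_REGION.api.aws/v1/organizations/workspaces/$workspace_id/archive" \
    "${args[@]}"
}
```

The `--aws-sigv4` option requires curl 7.75.0 or later.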

## Example (Google Cloud, Anthropic managed)

```bash
# The bearer token comes from your Application Default Credentials.
curl "https://claude.googleapis.com/v1/projects/$ANTHROPIC_GOOGLE_CLOUD_PROJECT/locations/global/claudeOrganization/invoke/v1/organizations/workspaces/$WORKSPACE_ID/archive" \
    -X POST \
    -H 'Content-Length: 0' \
    -H 'anthropic-version: 2026-10-21' \
    -H "Authorization: Bearer $(gcloud auth application-default print-access-token)"
```
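
All three examples share the same endpoint path and differ in base URL and authentication. The following is a minimal sketch that builds the URL for each platform from the base URLs shown in the examples. The `archive_url` function and the platform labels `anthropic`, `aws`, and `gcp` are hypothetical.

```bash
# Hypothetical helper: print the archive URL for a platform label and Workspace ID.
# The labels anthropic, aws, and gcp are illustrative, not API values.
archive_url() {
  local platform="$1" workspace_id="$2" base
  case "$platform" in
    anthropic) base="https://api.anthropic.com" ;;
    aws)       base="https://aws-external-anthropic.$AWS_REGION.api.aws" ;;
    gcp)       base="https://claude.googleapis.com/v1/projects/$ANTHROPIC_GOOGLE_CLOUD_PROJECT/locations/global/claudeOrganization/invoke" ;;
    *)         echo "unknown platform: $platform" >&2; return 1 ;;
  esac
  # The endpoint path is the same on every platform.
  printf '%s/v1/organizations/workspaces/%s/archive\n' "$base" "$workspace_id"
}

archive_url anthropic wrkspc_01AbCdEfGhJkLmNpQrStUvWx
# https://api.anthropic.com/v1/organizations/workspaces/wrkspc_01AbCdEfGhJkLmNpQrStUvWx/archive
```

The helper covers only the URL; each platform still needs its own authentication options.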