---
title: Artifacts
url: https://platform.claude.com/docs/en/api/beta/organization/analytics/artifacts
---

# Artifacts

## Get Artifact Activity

**GET** `/v1/organizations/analytics/artifacts`

Get artifact-creation activity for a given day, broken out by MIME type.

Returns the full (`artifact_type`, `is_shared`) cube for the organization.
Use `group_by[]` to break the cube out per product, per member, or per RBAC
group, and `filter[]` to scope it. Only grouped queries paginate; for all
other queries `next_page` is null. Requires an API key with the
`read:analytics` scope.

### Query parameters

- `date: string`

  The UTC day to get artifact activity for, in YYYY-MM-DD format. Must be no earlier than 2026-01-01. Data is typically available with a 1-day lag; the lag varies by query, and the error for a too-recent date names the latest available day. Figures may be revised by a few percent over the following days.

  format: date

- `"filter[]": optional array of string`

  Filters as `dimension:value`, e.g. `filter[]=rbac_group_id:{id}`. Repeat the parameter to combine filters: values for the same dimension are combined with OR, and different dimensions are combined with AND. An unsupported dimension returns 400. At most 100 entries. Supported dimensions on this endpoint and their value forms:

  - `artifact_type`: a canonical artifact MIME type (e.g. `text/markdown`) or `other`.

  - `is_shared`: `true` or `false`.

  - `product`: `chat_cowork_unified`, `chat`, `claude_code`, or `cowork` (the surfaces that create artifacts). `chat_cowork_unified` is accepted only where Chat and Cowork unified is available.

  - `rbac_group_id`: the tagged id (`rbac_group_...`, as emitted in responses and by the spend-limits API) or a bare group UUID. Matches users who held the group at any point during each covered UTC day (time-of-usage attribution).

  - `user_id`: a tagged user id (`user_...`), as emitted in responses.

  maxItems: 100

- `"group_by[]": optional array of BetaAnalyticsArtifactGroupBy`

  Dimensions to break results out by: any combination of `product`, `user_id`, and `rbac_group_id`. The ungrouped artifact-type cube is finite and returned in full; grouped queries multiply the cube and paginate via `next_page`. `product` takes the values `chat_cowork_unified`, `chat`, `claude_code`, or `cowork` (the surfaces that create artifacts). `rbac_group_id` attributes a user to every group they held at any point during the requested UTC day, so grouped rows are not an exclusive partition: a user who held two groups that day is counted in both groups' rows. At most 100 entries.

  maxItems: 100

  - `"product"`

  - `"rbac_group_id"`

  - `"user_id"`

- `limit: optional number`

  Maximum rows to return (1-1000, default 100). The ungrouped artifact-type cube is finite and returned in full; `limit` is the page size only when `group_by[]` multiplies the cube.

  minimum: 1, maximum: 1000

- `page: optional string`

  Opaque cursor from a previous response's `next_page` field. Valid only with `group_by[]`, because the ungrouped cube is never paginated.
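
A minimal sketch of how `filter[]` and `group_by[]` combine in one request. The function name `shared_artifacts_by_user` and the particular filter values are hypothetical choices for illustration; the endpoint and headers follow this page's example request.

```bash
# Hypothetical helper: per-user rows for shared Chat or Cowork artifacts.
# Usage: shared_artifacts_by_user YYYY-MM-DD
# The two product filters are ORed; is_shared is ANDed with them:
#   (product = chat OR product = cowork) AND is_shared = true
shared_artifacts_by_user() {
  curl -sS -G https://api.anthropic.com/v1/organizations/analytics/artifacts \
    -H 'anthropic-version: 2026-10-21' \
    -H "Authorization: Bearer $ANTHROPIC_API_KEY" \
    --data-urlencode "date=$1" \
    --data-urlencode 'filter[]=product:chat' \
    --data-urlencode 'filter[]=product:cowork' \
    --data-urlencode 'filter[]=is_shared:true' \
    --data-urlencode 'group_by[]=user_id' \
    --data-urlencode 'limit=500'
}
```

Call it as `shared_artifacts_by_user 2026-09-01`. With `-G`, `--data-urlencode` percent-encodes each value into the query string, which keeps characters such as the `+` in `image/svg+xml` intact when filtering by `artifact_type`.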

### Headers

- `"anthropic-version": optional string`

  The version of the Claude API you want to use.

  Read more about [versioning and our version history](https://platform.claude.com/docs/en/api/versioning?sdk=http).

### Returns

- `data: array of BetaAnalyticsArtifactActivity`

  - `artifact_type: string`

    Canonical artifact MIME type (e.g. `text/markdown`, `application/vnd.ant.react`, `image/svg+xml`), or `other`. Claude Code and Cowork artifacts report as `text/html`.

  - `artifacts_created_count: number`

    Number of artifacts created in this bucket on the requested day.

  - `distinct_user_count: number`

    Number of distinct users who created artifacts in this bucket on the requested day.

  - `is_shared: boolean`

    Whether the artifacts in this bucket have ever been shared. A Claude Code or Cowork artifact counts as shared once anyone beyond its creator may open it: named members, the whole organization, or anyone with the link.

  - `published_artifacts_created_count: number`

    Number of the artifacts counted in `artifacts_created_count` that have been published (for Claude Code and Cowork artifacts, open to anyone with the link). Never exceeds `artifacts_created_count`.

  - `product: optional string or null`

    Product that produced this row's activity: one of `chat`, `claude_code`, `cowork`, `office_agent`, or `chat_cowork_unified` (Chat and Cowork unified). Present only when the request grouped by `product`. These are the canonical Cost & Usage product names; an `office_agent` row's per-surface breakdown is in its `office_metrics`.

    The values that occur depend on the endpoint. On `/artifacts`, only `chat`, `claude_code`, `cowork`, and `chat_cowork_unified` occur (the surfaces that create artifacts). On `/plugins`, only `cowork`, `claude_code`, and `chat_cowork_unified` occur (the only surfaces with plugin attribution). `/apps/chat/projects` does not support the product dimension and rejects a `product` entry in `group_by[]` or `filter[]`.

  - `rbac_group_id: optional string or null`

    Tagged RBAC group identifier (`rbac_group_...`), matching the spend-limits API spelling. Present only when the request grouped by `rbac_group_id`.

  - `rbac_group_name: optional string or null`

    Resolved RBAC group display name, alongside `rbac_group_id` when name resolution is available. Null if the group has been deleted or its name could not be resolved; `rbac_group_id` remains the stable key.

  - `user_id: optional string or null`

    Tagged user identifier (e.g. `user_...`). Present only when the request grouped by `user_id`.

- `next_page: string or null`

  Cursor for the next page of a grouped query; always null for the ungrouped artifact-type cube, which is returned in full.
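
A minimal sketch of walking every page of a grouped query by passing `next_page` back as `page`. The function name `artifact_pages_by_group` is hypothetical. The sketch assumes that the last page returns a null `next_page`, that follow-up requests repeat the original parameters, and that the cursor contains no escaped quotes.

```bash
# Hypothetical helper: print each page of a query grouped by RBAC group.
# Usage: artifact_pages_by_group YYYY-MM-DD
artifact_pages_by_group() {
  local day cursor body
  day=$1
  cursor=
  while :; do
    # Send page= only when a cursor exists. Assumption: the other
    # parameters are repeated unchanged on every request.
    body=$(curl -fsS -G https://api.anthropic.com/v1/organizations/analytics/artifacts \
      -H 'anthropic-version: 2026-10-21' \
      -H "Authorization: Bearer $ANTHROPIC_API_KEY" \
      --data-urlencode "date=$day" \
      --data-urlencode 'group_by[]=rbac_group_id' \
      --data-urlencode 'limit=1000' \
      ${cursor:+--data-urlencode "page=$cursor"}) || return 1
    printf '%s\n' "$body"

    # Extract a string cursor; a null next_page does not match and yields "".
    # Assumption: the cursor contains no escaped quotes.
    cursor=$(printf '%s\n' "$body" | sed -n 's/.*"next_page": *"\([^"]*\)".*/\1/p')

    # Assumption: the last page returns a null next_page.
    [ -n "$cursor" ] || break
  done
}
```

The `sed` extraction only avoids a dependency; where `jq` is installed, `jq -r '.next_page // empty'` parses the field properly. Because group rows overlap, summing these pages can count the same artifact more than once, so take organization totals from the ungrouped cube instead.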

### Example

```bash
# Fetch the ungrouped cube for one UTC day; -G sends -d values as query parameters.
curl -G https://api.anthropic.com/v1/organizations/analytics/artifacts \
    -H 'anthropic-version: 2026-10-21' \
    -H "Authorization: Bearer $ANTHROPIC_API_KEY" \
    -d 'date=2026-09-01'
```
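
Because the data lag varies by query, a scheduled job cannot always request yesterday's date. The sketch below steps back one UTC day at a time until a request succeeds. The helper names `utc_days_ago` and `latest_artifact_activity` and the three-day window are hypothetical, and the sketch assumes a too-recent date returns an HTTP status of 400 or above.

```bash
# Hypothetical helper: print the UTC date N days ago as YYYY-MM-DD.
utc_days_ago() {
  local epoch
  epoch=$(( $(date +%s) - $1 * 86400 ))
  # GNU date accepts -d @epoch; BSD/macOS date accepts -r epoch.
  date -u -d "@$epoch" +%F 2>/dev/null || date -u -r "$epoch" +%F
}

# Hypothetical helper: print the cube for the most recent available day,
# trying lags of 1 to 3 days (an arbitrary window).
latest_artifact_activity() {
  local lag
  for lag in 1 2 3; do
    # Assumption: a too-recent date returns HTTP >= 400, so -f exits non-zero.
    if curl -fsS -G https://api.anthropic.com/v1/organizations/analytics/artifacts \
      -H 'anthropic-version: 2026-10-21' \
      -H "Authorization: Bearer $ANTHROPIC_API_KEY" \
      -d "date=$(utc_days_ago "$lag")"; then
      return 0
    fi
  done
  return 1
}
```

This loop retries on any failure, including an invalid key. A stricter client could read the latest available day from the error message and retry once with that date.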

#### Response (200)

```json
{
  "data": [
    {
      "artifact_type": "artifact_type",
      "artifacts_created_count": 0,
      "distinct_user_count": 0,
      "is_shared": true,
      "published_artifacts_created_count": 0,
      "product": "product",
      "rbac_group_id": "rbac_group_id",
      "rbac_group_name": "rbac_group_name",
      "user_id": "user_id"
    }
  ],
  "next_page": "next_page"
}
```
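
A minimal sketch of collapsing an ungrouped response over `is_shared` to get one total per MIME type. The function name `artifact_totals` is hypothetical, and the sketch assumes `jq` is installed and that each artifact falls in exactly one (`artifact_type`, `is_shared`) bucket.

```bash
# Hypothetical helper: read an ungrouped response on stdin and print one
# tab-separated line per type: artifact_type, created, published.
# Assumption: each artifact is in exactly one bucket, so counts are additive.
artifact_totals() {
  jq -r '
    .data
    | group_by(.artifact_type)[]
    | [ .[0].artifact_type,
        (map(.artifacts_created_count) | add),
        (map(.published_artifacts_created_count) | add) ]
    | @tsv'
}
```

Pipe the output of the ungrouped `curl` request into `artifact_totals`. The sketch leaves out `distinct_user_count` on purpose: a user who created both shared and unshared artifacts of one type appears in both buckets, so that field cannot be summed.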