---
title: Attach Bundle
url: https://platform.claude.com/docs/en/api/beta/organization/claude_tag/bundles/targets/create
---

# Attach Bundle

**POST** `/v1/organizations/claude_tag/bundles/{bundle_id}/targets`

Attach a Bundle to a Slack channel or a Slack workspace. A Bundle attached to a workspace can be used in the workspace and in every channel in it. Attaching a Bundle to a channel or workspace it is already attached to returns the existing Bundle Target. The channel or workspace must already be set up: attaching a Bundle never sets up a channel. A group direct message cannot have a Bundle attached, and the request returns 400.
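
Because a repeated attach returns the existing Bundle Target, sending the same request twice should yield the same `id`. The minimal sketch below checks that. The function names are hypothetical, the URL and headers are copied from the Example section, and `ANTHROPIC_API_KEY` is assumed to hold a key with the required scope.

```bash
# Hypothetical helper: attach Bundle $1 to Slack channel $2 and print the response body.
# Assumes ANTHROPIC_API_KEY is set in the environment.
attach_to_channel() {
  curl -sS "https://api.anthropic.com/v1/organizations/claude_tag/bundles/$1/targets" \
    -H 'Content-Type: application/json' \
    -H 'anthropic-version: 2026-10-21' \
    -H 'anthropic-beta: experimental-claude-tag-2026-10-21' \
    -H "Authorization: Bearer $ANTHROPIC_API_KEY" \
    -d "{\"type\": \"slack_channel\", \"slack_channel_id\": \"$2\"}"
}

# Hypothetical helper: read a flat JSON object on stdin and print its "id" value.
target_id() {
  tr -d '\n' | sed -n 's/.*"id": *"\([^"]*\)".*/\1/p'
}

# Hypothetical check: succeed only if two attaches return the same non-empty id.
attach_is_repeatable() {
  first=$(attach_to_channel "$1" "$2" | target_id)
  second=$(attach_to_channel "$1" "$2" | target_id)
  [ -n "$first" ] && [ "$first" = "$second" ]
}
```

This property is what makes it reasonable to retry an attach after a timeout without first checking whether it succeeded.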

## Path parameters

- `bundle_id: string`

  The Bundle's identifier, starting with `capp_`.
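
A client can check the `capp_` prefix before building the request URL, which catches a Bundle Target or channel identifier passed by mistake. This is a small sketch; `targets_url` is a hypothetical name, and the base URL comes from the Example section.

```bash
# Hypothetical helper: print the endpoint URL for Bundle $1.
# Fails if $1 does not start with capp_ followed by at least one character.
targets_url() {
  case "$1" in
    capp_?*)
      printf 'https://api.anthropic.com/v1/organizations/claude_tag/bundles/%s/targets\n' "$1"
      ;;
    *)
      echo "not a Bundle identifier: $1" >&2
      return 1
      ;;
  esac
}
```

The prefix check only confirms the shape of the value, not that the Bundle exists.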

## Headers

- `"anthropic-version": optional string`

  The version of the Claude API you want to use.

  Read more about [versioning and our version history](https://platform.claude.com/docs/en/api/versioning?sdk=http).

- `"anthropic-beta": optional array of AnthropicBeta`

  This endpoint is in beta: requests must send `experimental-claude-tag-2026-10-21` in this header.

  - `string`

  - `"computer-use-2024-10-22"`

  - `"computer-use-2025-01-24"`

  - `"output-128k-2025-02-19"`

  - `"mcp-client-2025-04-04"`

  - `"mcp-client-2025-11-20"`

  - `"dev-full-thinking-2025-05-14"`

  - `"interleaved-thinking-2025-05-14"`

  - `"code-execution-2025-05-22"`

  - `"context-1m-2025-08-07"`

  - `"context-management-2025-06-27"`

  - `"model-context-window-exceeded-2025-08-26"`

  - `"fast-mode-2026-02-01"`

  - `"output-300k-2026-03-24"`

  - `"user-profiles-2026-03-24"`

  - `"user-profiles-2026-08-18"`

  - `"user-profiles-2026-09-04"`

  - `"advisor-tool-2026-03-01"`

  - `"managed-agents-2026-04-01"`

  - `"dreaming-2026-04-21"`

  - `"thinking-token-count-2026-05-13"`

  - `"server-side-fallback-2026-06-01"`

  - `"server-side-fallback-2026-07-01"`

  - `"fallback-credit-2026-06-01"`

  - `"fallback-credit-2026-07-01"`

  - `"agent-memory-2026-07-22"`

  - `"mid-conversation-tool-changes-2026-07-01"`

  - `"compact-2026-01-12"`

  - `"computer-use-2025-11-24"`

  - `"mcp-tunnels-2026-06-22"`

  - `"structured-outputs-2025-11-13"`

  - `"task-budgets-2026-03-13"`

  - `"thinking-display-updates-2026-08-18"`

  - `"mid-conversation-output-config-2026-07-01"`

  - `"thinking-binding-controls-2026-08-01"`

  - `"mid-conversation-system-clear-at-2026-08-21"`

  - `"compact-2026-09-04"`

  - `"inline-tools-2026-09-15"`

  - `"mcp-client-2026-09-15"`

  - `"ce-plugins-2026-09-01"`

  - `"spend-limit-reads-2026-09-26"`

  - `"telemetry-destinations-2026-08-11"`

  - `"webhooks-2026-10-07"`

  - `"admin-user-sign-out-2026-10-08"`

  - `"message-threads-2026-08-12"`

  - `"analytics-usage-cost-2026-08-24"`

  - `"experimental-claude-tag-2026-10-21"`

  - `"admin-ip-allowlist-2026-10-22"`

  - `"ce-claude-code-managed-settings-2026-10-06"`

  - `"ce-connectors-2026-09-16"`

  - `"ce-project-tags-2026-10-09"`

  - `"efs-2026-10-01"`

  - `"google-managed-data-controls-2026-09-01"`

  - `"mcp-client-2026-11-21"`

  - `"platform-efs-attestation-2026-11-05"`

  - `"resumption-2026-10-08"`

  - `"thinking-display-titles-2026-12-01"`

  - `"user-profiles-billing-2026-10-01"`
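
Since this endpoint requires one specific beta value, it can help to build the header in one place so that value is never left out. The sketch below assumes that several beta values are sent as one comma-separated header value; `beta_header` is a hypothetical name.

```bash
# Hypothetical helper: print an anthropic-beta header that always starts with
# the value this endpoint requires, followed by any extra values passed in.
# Assumption: multiple values are joined with commas.
beta_header() {
  required='experimental-claude-tag-2026-10-21'
  value=$required
  for name in "$@"; do
    # Skip the required value if the caller passed it again.
    [ "$name" = "$required" ] || value="$value,$name"
  done
  printf 'anthropic-beta: %s\n' "$value"
}
```

The result can be passed to curl as `-H "$(beta_header)"`.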

## Body parameters

- `target: BetaClaudeTagBundleTargetCreate`

  - `BetaClaudeTagSlackChannelBundleTargetCreate object`

    Attach the Bundle to a Slack channel.

    - `type: "slack_channel"`

    - `slack_channel_id: string`

      The identifier of the Slack channel to attach the Bundle to, starting with `slch_`. It is the channel object's `id`, not Slack's `channel_id`.

      minLength: 8, maxLength: 64

  - `BetaClaudeTagSlackWorkspaceBundleTargetCreate object`

    Attach the Bundle to a Slack workspace.

    - `type: "slack_workspace"`

    - `slack_workspace_id: string`

      The identifier of the Slack workspace to attach the Bundle to, starting with `slws_`.

      minLength: 8, maxLength: 64
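
The two variants above differ in their `type` and identifier field, and the identifier's prefix is enough to choose between them. The sketch below builds the body that way and applies the length limits. It assumes the fields are sent at the top level of the body, as in the Example section, and that identifiers contain no characters that need JSON escaping; `target_body` is a hypothetical name.

```bash
# Hypothetical helper: print the JSON request body for identifier $1.
# Assumptions: fields go at the top level, and $1 needs no JSON escaping.
target_body() {
  id=$1
  # Both identifier fields allow 8 to 64 characters.
  if [ "${#id}" -lt 8 ] || [ "${#id}" -gt 64 ]; then
    echo "identifier must be 8 to 64 characters: $id" >&2
    return 1
  fi
  # Choose the variant from the identifier's prefix.
  case "$id" in
    slch_*) printf '{"type": "slack_channel", "slack_channel_id": "%s"}\n' "$id" ;;
    slws_*) printf '{"type": "slack_workspace", "slack_workspace_id": "%s"}\n' "$id" ;;
    *)
      echo "identifier must start with slch_ or slws_: $id" >&2
      return 1
      ;;
  esac
}
```

Any value without one of the two prefixes, such as a Slack `channel_id` passed in place of the channel object's `id`, is rejected before a request is sent.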

## Returns

- `BetaClaudeTagBundleTarget = BetaClaudeTagSlackChannelBundleTarget or BetaClaudeTagSlackWorkspaceBundleTarget`

  One Bundle attached to one Slack channel or one Slack workspace. More target types may be added in the future.

  - `BetaClaudeTagSlackChannelBundleTarget object`

    One Bundle attached to one Slack channel. The Bundle can be used in that channel only.

    - `type: "slack_channel"`

    - `id: string`

      The Bundle Target's identifier, starting with `btgt_`. It is unique across Bundle Targets, and the same Bundle and target always produce the same identifier, even after the Bundle is detached and attached again. Treat it as opaque.

    - `created_at: string`

      Time the Bundle was attached.

      format: date-time

    - `slack_channel_id: string`

      The identifier of the Slack channel the Bundle is attached to, starting with `slch_`. It is the channel object's `id`, not Slack's `channel_id`.

  - `BetaClaudeTagSlackWorkspaceBundleTarget object`

    One Bundle attached to one Slack workspace. The Bundle can be used in the workspace and in every channel in it.

    - `type: "slack_workspace"`

    - `id: string`

      The Bundle Target's identifier, starting with `btgt_`. It is unique across Bundle Targets, and the same Bundle and target always produce the same identifier, even after the Bundle is detached and attached again. Treat it as opaque.

    - `created_at: string`

      Time the Bundle was attached.

      format: date-time

    - `slack_workspace_id: string`

      The identifier of the Slack workspace the Bundle is attached to, starting with `slws_`.
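
Because the set of target types is open, a client would typically branch on `type` and keep a fallback for values it does not know. The sketch below shows one way to do that. The function names and the output format are hypothetical, and the `sed` extraction assumes a flat JSON object with plain string values; a real JSON parser is safer in production.

```bash
# Hypothetical helper: print string field $1 from the flat JSON object in $2.
# Assumption: values contain no escaped quotes.
json_field() {
  printf '%s' "$2" | tr -d '\n' | sed -n "s/.*\"$1\": *\"\([^\"]*\)\".*/\1/p"
}

# Hypothetical helper: print a one-line summary of the Bundle Target in $1.
describe_target() {
  id=$(json_field id "$1")
  target_type=$(json_field type "$1")
  case "$target_type" in
    slack_channel)   echo "$id: channel $(json_field slack_channel_id "$1")" ;;
    slack_workspace) echo "$id: workspace $(json_field slack_workspace_id "$1")" ;;
    # Report an unrecognized type instead of failing on it.
    *)               echo "$id: unrecognized target type $target_type" ;;
  esac
}
```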

## Errors

Any method can also return the general [HTTP errors](https://platform.claude.com/docs/en/api/errors?sdk=http).

Each code below is the value of `error.details.error_code` in the response body.

- `api_key_scope_missing` (HTTP status 403)

  The API key lacks the scope the request needs: `read:claude_tag` for a read, `write:claude_tag` for a change.

- `claude_tag_writes_not_enabled` (HTTP status 403)

  Changes through the Claude Tag API are not enabled for the organization.

- `compliance_configuration_restricted` (HTTP status 403)

  The organization's compliance configuration does not let Claude Tag store anything new.

- `organization_level_scoped_api_key_required` (HTTP status 403)

  The credential is not a scoped API key bound at the organization level.
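
All four codes above share HTTP status 403, so the status alone does not identify the cause. A minimal sketch, assuming `error_code` appears once in the body and that an attach counts as a change, reads the code and maps it to a short hint. `explain_error` and the hint wording are hypothetical.

```bash
# Hypothetical helper: print a short hint for the error response body in $1.
explain_error() {
  # Assumption: "error_code" occurs once, under error.details.
  code=$(printf '%s' "$1" | tr -d '\n' | sed -n 's/.*"error_code": *"\([^"]*\)".*/\1/p')
  case "$code" in
    api_key_scope_missing)
      # Assumption: attaching is a change, so the write scope applies.
      echo 'use a key with the write:claude_tag scope' ;;
    claude_tag_writes_not_enabled)
      echo 'changes through the API are not enabled for the organization' ;;
    compliance_configuration_restricted)
      echo 'the compliance configuration blocks storing new data' ;;
    organization_level_scoped_api_key_required)
      echo 'use a scoped API key bound at the organization level' ;;
    *)
      echo 'see the general HTTP errors' ;;
  esac
}
```

These causes concern the key or the organization's settings, so resending the same request unchanged is unlikely to help.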

## Example

```bash
# Attach the Bundle in $BUNDLE_ID to a Slack channel.
curl "https://api.anthropic.com/v1/organizations/claude_tag/bundles/$BUNDLE_ID/targets" \
    -H 'Content-Type: application/json' \
    -H 'anthropic-version: 2026-10-21' \
    -H 'anthropic-beta: experimental-claude-tag-2026-10-21' \
    -H "Authorization: Bearer $ANTHROPIC_API_KEY" \
    -d '{
          "slack_channel_id": "slch_01SvpyRQK3nN6eH9uhRA7n1q",
          "type": "slack_channel"
        }'
```

### Response (200)

```json
{
  "id": "id",
  "created_at": "2019-12-27T18:11:19.117Z",
  "slack_channel_id": "slack_channel_id",
  "type": "slack_channel"
}
```
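
The request above targets a channel. A workspace attach should use the same URL and headers with a different body, as in this sketch. It assumes the workspace fields are also sent at the top level of the body; `attach_to_workspace` is a hypothetical name.

```bash
# Hypothetical helper: attach Bundle $1 to Slack workspace $2.
# Assumes ANTHROPIC_API_KEY is set and the body mirrors the channel request.
attach_to_workspace() {
  curl -sS "https://api.anthropic.com/v1/organizations/claude_tag/bundles/$1/targets" \
    -H 'Content-Type: application/json' \
    -H 'anthropic-version: 2026-10-21' \
    -H 'anthropic-beta: experimental-claude-tag-2026-10-21' \
    -H "Authorization: Bearer $ANTHROPIC_API_KEY" \
    -d "{\"slack_workspace_id\": \"$2\", \"type\": \"slack_workspace\"}"
}
```

Call it as `attach_to_workspace "$BUNDLE_ID" "$WORKSPACE_ID"`, where `WORKSPACE_ID` is a hypothetical variable holding an identifier that starts with `slws_`.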