---
title: Bundles
url: https://platform.claude.com/docs/en/api/beta/organization/claude_tag/bundles
---

# Bundles

## List Bundles

**GET** `/v1/organizations/claude_tag/bundles`

List the organization's Bundles, newest first by `created_at`. A Bundle that Claude Tag manages for itself is not listed.

### Query parameters

- `limit: optional number`

  Number of items to return per page, between 1 and 100. Defaults to 20.

  format: int32, maximum: 100

- `page: optional string`

  Opaque cursor from a previous response's `next_page`.

### Headers

- `"anthropic-version": optional string`

  The version of the Claude API you want to use.

  Read more about [versioning and our version history](https://platform.claude.com/docs/en/api/versioning?sdk=http).

- `"anthropic-beta": optional array of AnthropicBeta`

  This endpoint is in beta: requests must send `experimental-claude-tag-2026-10-21` in this header.

  - `string`

  - `"computer-use-2024-10-22"`

  - `"computer-use-2025-01-24"`

  - `"output-128k-2025-02-19"`

  - `"mcp-client-2025-04-04"`

  - `"mcp-client-2025-11-20"`

  - `"dev-full-thinking-2025-05-14"`

  - `"interleaved-thinking-2025-05-14"`

  - `"code-execution-2025-05-22"`

  - `"context-1m-2025-08-07"`

  - `"context-management-2025-06-27"`

  - `"model-context-window-exceeded-2025-08-26"`

  - `"fast-mode-2026-02-01"`

  - `"output-300k-2026-03-24"`

  - `"user-profiles-2026-03-24"`

  - `"user-profiles-2026-08-18"`

  - `"user-profiles-2026-09-04"`

  - `"advisor-tool-2026-03-01"`

  - `"managed-agents-2026-04-01"`

  - `"dreaming-2026-04-21"`

  - `"thinking-token-count-2026-05-13"`

  - `"server-side-fallback-2026-06-01"`

  - `"server-side-fallback-2026-07-01"`

  - `"fallback-credit-2026-06-01"`

  - `"fallback-credit-2026-07-01"`

  - `"agent-memory-2026-07-22"`

  - `"mid-conversation-tool-changes-2026-07-01"`

  - `"compact-2026-01-12"`

  - `"computer-use-2025-11-24"`

  - `"mcp-tunnels-2026-06-22"`

  - `"structured-outputs-2025-11-13"`

  - `"task-budgets-2026-03-13"`

  - `"thinking-display-updates-2026-08-18"`

  - `"mid-conversation-output-config-2026-07-01"`

  - `"thinking-binding-controls-2026-08-01"`

  - `"mid-conversation-system-clear-at-2026-08-21"`

  - `"compact-2026-09-04"`

  - `"inline-tools-2026-09-15"`

  - `"mcp-client-2026-09-15"`

  - `"ce-plugins-2026-09-01"`

  - `"spend-limit-reads-2026-09-26"`

  - `"telemetry-destinations-2026-08-11"`

  - `"webhooks-2026-10-07"`

  - `"admin-user-sign-out-2026-10-08"`

  - `"message-threads-2026-08-12"`

  - `"analytics-usage-cost-2026-08-24"`

  - `"experimental-claude-tag-2026-10-21"`

  - `"admin-ip-allowlist-2026-10-22"`

  - `"ce-claude-code-managed-settings-2026-10-06"`

  - `"ce-connectors-2026-09-16"`

  - `"ce-project-tags-2026-10-09"`

  - `"efs-2026-10-01"`

  - `"google-managed-data-controls-2026-09-01"`

  - `"mcp-client-2026-11-21"`

  - `"platform-efs-attestation-2026-11-05"`

  - `"resumption-2026-10-08"`

  - `"thinking-display-titles-2026-12-01"`

  - `"user-profiles-billing-2026-10-01"`

### Returns

- `data: array of BetaClaudeTagBundle`

  Bundles on this page, newest first.

  - `type: "bundle"`

  - `id: string`

    The Bundle's identifier. Starts with `capp_`.

  - `created_at: string`

    Time the Bundle was created.

    format: date-time

  - `description: string or null`

    What the Bundle is for. Null when it has none.

  - `display_name: string`

    The Bundle's name. Always set.

  - `instructions: string or null`

    Instructions for Claude, added to the instructions of every session that can use the Bundle. Null when it has none.

  - `updated_at: string`

    Time of the last change to the Bundle.

    format: date-time

- `next_page: string or null`

  Cursor for the next page. Null on the last page.
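
To read every Bundle, pass each response's `next_page` back as `page` until it is null. The following is a minimal sketch, assuming `curl` and `jq` are installed and `ANTHROPIC_API_KEY` is set. The function name `list_all_bundles` is hypothetical.

```bash
# Hypothetical helper: print "id<TAB>display_name" for every Bundle.
# Assumes curl and jq are installed and ANTHROPIC_API_KEY is set.
list_all_bundles() {
  local url='https://api.anthropic.com/v1/organizations/claude_tag/bundles'
  local page='' body
  while :; do
    # -G sends the --data-urlencode pairs as the query string.
    # The page parameter is added only once a cursor is known.
    body=$(curl -sS --fail -G "$url" \
      --data-urlencode 'limit=100' \
      ${page:+--data-urlencode "page=$page"} \
      -H 'anthropic-version: 2026-10-21' \
      -H 'anthropic-beta: experimental-claude-tag-2026-10-21' \
      -H "Authorization: Bearer $ANTHROPIC_API_KEY") || return 1

    printf '%s' "$body" | jq -r '.data[] | [.id, .display_name] | @tsv'

    # next_page is null on the last page, which jq turns into an empty string.
    page=$(printf '%s' "$body" | jq -r '.next_page // empty')
    [ -n "$page" ] || break
  done
}
```

The cursor is opaque, so the sketch URL-encodes it and sends it back unchanged.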

### Errors

Any method can also return the general [HTTP errors](https://platform.claude.com/docs/en/api/errors?sdk=http).

Each code below is the value of `error.details.error_code` in the response body.

- `api_key_scope_missing` (HTTP status 403)

  The API key lacks the scope the request needs: `read:claude_tag` for a read, `write:claude_tag` for a change.

- `claude_tag_writes_not_enabled` (HTTP status 403)

  Changes through the Claude Tag API are not enabled for the organization.

- `compliance_configuration_restricted` (HTTP status 403)

  The organization's compliance configuration does not let Claude Tag store anything new.

- `organization_level_scoped_api_key_required` (HTTP status 403)

  The credential is not a scoped API key that is bound at the organization level.
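
Because all of these codes share HTTP status 403, a client has to read `error.details.error_code` to tell them apart. This is a minimal sketch, assuming `jq` is installed. The function name `explain_error` and its messages are hypothetical.

```bash
# Hypothetical helper: read an error response body on stdin and print a hint.
# Assumes jq is installed. The messages are illustrative, not API output.
explain_error() {
  local code
  # Yields an empty string when the body carries no error_code.
  code=$(jq -r '.error.details.error_code // empty')
  case "$code" in
    api_key_scope_missing)
      echo 'Use a key with read:claude_tag (reads) or write:claude_tag (changes).' ;;
    organization_level_scoped_api_key_required)
      echo 'Use a scoped API key bound at the organization level.' ;;
    claude_tag_writes_not_enabled | compliance_configuration_restricted)
      echo "Blocked by the organization's configuration: $code" ;;
    '')
      echo 'No error_code in the body.' ;;
    *)
      echo "Unhandled error_code: $code" ;;
  esac
}
```

When you pipe a response into it, leave out curl's `--fail` flag, which discards the body of an error response.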

### Example

```bash
curl https://api.anthropic.com/v1/organizations/claude_tag/bundles \
    -H 'anthropic-version: 2026-10-21' \
    -H 'anthropic-beta: experimental-claude-tag-2026-10-21' \
    -H "Authorization: Bearer $ANTHROPIC_API_KEY"
```

#### Response (200)

```json
{
  "data": [
    {
      "id": "id",
      "created_at": "2019-12-27T18:11:19.117Z",
      "description": "description",
      "display_name": "display_name",
      "instructions": "instructions",
      "type": "bundle",
      "updated_at": "2019-12-27T18:11:19.117Z"
    }
  ],
  "next_page": "next_page"
}
```

## Create Bundle

**POST** `/v1/organizations/claude_tag/bundles`

Create a Bundle. The new Bundle grants nothing and is not attached to anything.

Two Bundles can have the same `display_name`, so sending the request again creates a second Bundle. After a timeout or a 5xx error, wait briefly, then list the Bundles to check whether the first request succeeded before you send it again.

The request returns HTTP status 400 if the organization already has 400 or more Bundles.
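
The check-before-retry advice can be sketched as follows. It assumes `curl` and `jq` are installed, `ANTHROPIC_API_KEY` is set, and no other Bundle among the 100 newest already uses the name. The function name `create_bundle_once`, the three attempts, the 30-second timeout, and the 5-second wait are hypothetical choices.

```bash
# Hypothetical helper: create a Bundle and print its id, avoiding duplicates.
# Assumes the name is not already used by one of the 100 newest Bundles.
create_bundle_once() {
  local name=$1 payload resp status listing id attempt
  local url='https://api.anthropic.com/v1/organizations/claude_tag/bundles'
  payload=$(jq -cn --arg n "$name" '{display_name: $n}')

  for attempt in 1 2 3; do
    # -w appends the HTTP status as the last line. A transport failure
    # such as a timeout is recorded as 000.
    resp=$(curl -sS --max-time 30 -w '\n%{http_code}' "$url" \
      -H 'Content-Type: application/json' \
      -H 'anthropic-version: 2026-10-21' \
      -H 'anthropic-beta: experimental-claude-tag-2026-10-21' \
      -H "Authorization: Bearer $ANTHROPIC_API_KEY" \
      -d "$payload") || resp='000'
    status=$(printf '%s\n' "$resp" | tail -n 1)

    case "$status" in
      200) printf '%s\n' "$resp" | sed '$d' | jq -r '.id'; return 0 ;;
      000 | 5??) echo "attempt $attempt: outcome unknown ($status)" >&2 ;;
      *) printf '%s\n' "$resp" >&2; return 1 ;;  # Other errors are not retried.
    esac

    sleep 5
    # The list is newest first, so a Bundle just created is on the first page.
    # If the list call fails, stop rather than risk a duplicate.
    listing=$(curl -sS --fail "$url?limit=100" \
      -H 'anthropic-version: 2026-10-21' \
      -H 'anthropic-beta: experimental-claude-tag-2026-10-21' \
      -H "Authorization: Bearer $ANTHROPIC_API_KEY") || return 1
    id=$(printf '%s' "$listing" | jq -r --arg n "$name" \
      '[.data[] | select(.display_name == $n) | .id][0] // empty')
    if [ -n "$id" ]; then
      echo "$id"
      return 0
    fi
  done
  return 1
}
```

If names are reused in your organization, also compare `created_at` with the time of the first attempt before you treat a match as your Bundle.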

### Headers

- `"anthropic-version": optional string`

  The version of the Claude API you want to use.

  Read more about [versioning and our version history](https://platform.claude.com/docs/en/api/versioning?sdk=http).

- `"anthropic-beta": optional array of AnthropicBeta`

  This endpoint is in beta: requests must send `experimental-claude-tag-2026-10-21` in this header.

### Body parameters

- `display_name: string`

  The Bundle's name: a single line of up to 200 bytes (UTF-8) that is not blank. Another Bundle can have the same name.

- `description: optional string or null`

  What the Bundle is for, up to 2,000 bytes (UTF-8). Leading and trailing white space is removed. If null or blank, the Bundle has no description.

- `instructions: optional string or null`

  Instructions for Claude, up to 10,000 bytes (UTF-8), added to the instructions of every session that can use the Bundle. If null or empty, the Bundle has no instructions.
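
The limits count UTF-8 bytes, not characters, so a name with non-ASCII characters reaches 200 bytes in fewer than 200 characters. A minimal client-side check might look like this, assuming the arguments are already UTF-8 encoded. The names `byte_len` and `check_bundle_fields` are hypothetical, and the server's validation remains authoritative.

```bash
# Hypothetical helper: print the length of $1 in bytes.
byte_len() {
  echo $(( $(printf '%s' "$1" | wc -c) ))
}

# Hypothetical helper: check display_name, description, and instructions
# against the documented limits. Assumes UTF-8 input. The description is
# measured before trimming, which is the stricter reading of the limit.
check_bundle_fields() {
  local name=$1 description=${2-} instructions=${3-}
  case "$name" in
    *[![:space:]]*) ;;  # Contains at least one non-space character.
    *) echo 'display_name is blank' >&2; return 1 ;;
  esac
  if [ $(( $(printf '%s' "$name" | wc -l) )) -gt 0 ]; then
    echo 'display_name must be a single line' >&2; return 1
  fi
  if [ "$(byte_len "$name")" -gt 200 ]; then
    echo 'display_name exceeds 200 bytes' >&2; return 1
  fi
  if [ "$(byte_len "$description")" -gt 2000 ]; then
    echo 'description exceeds 2,000 bytes' >&2; return 1
  fi
  if [ "$(byte_len "$instructions")" -gt 10000 ]; then
    echo 'instructions exceed 10,000 bytes' >&2; return 1
  fi
}
```

For example, a two-byte character repeated 100 times fits in `display_name`, but 101 repetitions do not.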

### Returns

- `BetaClaudeTagBundle object`

  A named set of resources that Claude can access in a Slack channel or workspace: connectors, Plugins, repositories, credentials, and domains. You can create and edit a Bundle in claude.ai or through this API. You can change its connectors or delete the Bundle only in claude.ai.

  - `type: "bundle"`

  - `id: string`

    The Bundle's identifier. Starts with `capp_`.

  - `created_at: string`

    Time the Bundle was created.

    format: date-time

  - `description: string or null`

    What the Bundle is for. Null when it has none.

  - `display_name: string`

    The Bundle's name. Always set.

  - `instructions: string or null`

    Instructions for Claude, added to the instructions of every session that can use the Bundle. Null when it has none.

  - `updated_at: string`

    Time of the last change to the Bundle.

    format: date-time

### Errors

Any method can also return the general [HTTP errors](https://platform.claude.com/docs/en/api/errors?sdk=http).

Each code below is the value of `error.details.error_code` in the response body.

- `bundle_limit_exceeded` (HTTP status 400)

  The organization has reached the limit on Bundles.

- `cmek_not_ruled_out` (HTTP status 400)

  The request is not supported for an organization that may use customer-managed encryption keys.

- `cmek_operation_unsupported` (HTTP status 400)

  The request is not supported for an organization that uses customer-managed encryption keys.

- `api_key_scope_missing` (HTTP status 403)

  The API key lacks the scope the request needs: `read:claude_tag` for a read, `write:claude_tag` for a change.

- `claude_tag_writes_not_enabled` (HTTP status 403)

  Changes through the Claude Tag API are not enabled for the organization.

- `compliance_configuration_restricted` (HTTP status 403)

  The organization's compliance configuration does not let Claude Tag store anything new.

- `organization_level_scoped_api_key_required` (HTTP status 403)

  The credential is not a scoped API key that is bound at the organization level.

- `remote_sessions_not_enabled` (HTTP status 403)

  Remote sessions are not enabled for the organization.

### Example

```bash
curl https://api.anthropic.com/v1/organizations/claude_tag/bundles \
    -H 'Content-Type: application/json' \
    -H 'anthropic-version: 2026-10-21' \
    -H 'anthropic-beta: experimental-claude-tag-2026-10-21' \
    -H "Authorization: Bearer $ANTHROPIC_API_KEY" \
    -d '{
          "display_name": "display_name"
        }'
```

#### Response (200)

```json
{
  "id": "id",
  "created_at": "2019-12-27T18:11:19.117Z",
  "description": "description",
  "display_name": "display_name",
  "instructions": "instructions",
  "type": "bundle",
  "updated_at": "2019-12-27T18:11:19.117Z"
}
```

## Get Bundle

**GET** `/v1/organizations/claude_tag/bundles/{bundle_id}`

Get one Bundle. The response does not include what the Bundle grants. Use Get Bundle Plugins, Get Bundle Repositories, List Bundle Credentials, and List Bundle Domains to read its Plugins, repositories, credentials (without any secret), and domains, respectively.
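
To see a Bundle together with its Plugins, make two requests and merge the results on the client. This is a minimal sketch, assuming `curl` and `jq` are installed and `ANTHROPIC_API_KEY` is set. The names `claude_tag_get` and `show_bundle` are hypothetical, and the merged object is not a shape the API returns.

```bash
# Hypothetical helper: GET a URL with the headers these endpoints use.
claude_tag_get() {
  curl -sS --fail "$1" \
    -H 'anthropic-version: 2026-10-21' \
    -H 'anthropic-beta: experimental-claude-tag-2026-10-21' \
    -H "Authorization: Bearer $ANTHROPIC_API_KEY"
}

# Hypothetical helper: print the Bundle with a plugin_ids field added locally.
show_bundle() {
  local base="https://api.anthropic.com/v1/organizations/claude_tag/bundles/$1"
  local bundle plugins
  bundle=$(claude_tag_get "$base") || return 1
  plugins=$(claude_tag_get "$base/plugins") || return 1
  jq -n --argjson b "$bundle" --argjson p "$plugins" \
    '$b + {plugin_ids: $p.plugin_ids}'
}
```

Call it with the identifier, as in `show_bundle "$BUNDLE_ID"`.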

### Path parameters

- `bundle_id: string`

  The Bundle's identifier, starting with `capp_`.

### Headers

- `"anthropic-version": optional string`

  The version of the Claude API you want to use.

  Read more about [versioning and our version history](https://platform.claude.com/docs/en/api/versioning?sdk=http).

- `"anthropic-beta": optional array of AnthropicBeta`

  This endpoint is in beta: requests must send `experimental-claude-tag-2026-10-21` in this header.

### Returns

- `BetaClaudeTagBundle object`

  A named set of resources that Claude can access in a Slack channel or workspace: connectors, Plugins, repositories, credentials, and domains. You can create and edit a Bundle in claude.ai or through this API. You can change its connectors or delete the Bundle only in claude.ai.

  - `type: "bundle"`

  - `id: string`

    The Bundle's identifier. Starts with `capp_`.

  - `created_at: string`

    Time the Bundle was created.

    format: date-time

  - `description: string or null`

    What the Bundle is for. Null when it has none.

  - `display_name: string`

    The Bundle's name. Always set.

  - `instructions: string or null`

    Instructions for Claude, added to the instructions of every session that can use the Bundle. Null when it has none.

  - `updated_at: string`

    Time of the last change to the Bundle.

    format: date-time

### Errors

Any method can also return the general [HTTP errors](https://platform.claude.com/docs/en/api/errors?sdk=http).

Each code below is the value of `error.details.error_code` in the response body.

- `api_key_scope_missing` (HTTP status 403)

  The API key lacks the scope the request needs: `read:claude_tag` for a read, `write:claude_tag` for a change.

- `claude_tag_writes_not_enabled` (HTTP status 403)

  Changes through the Claude Tag API are not enabled for the organization.

- `compliance_configuration_restricted` (HTTP status 403)

  The organization's compliance configuration does not let Claude Tag store anything new.

- `organization_level_scoped_api_key_required` (HTTP status 403)

  The credential is not a scoped API key that is bound at the organization level.

### Example

```bash
curl "https://api.anthropic.com/v1/organizations/claude_tag/bundles/$BUNDLE_ID" \
    -H 'anthropic-version: 2026-10-21' \
    -H 'anthropic-beta: experimental-claude-tag-2026-10-21' \
    -H "Authorization: Bearer $ANTHROPIC_API_KEY"
```

#### Response (200)

```json
{
  "id": "id",
  "created_at": "2019-12-27T18:11:19.117Z",
  "description": "description",
  "display_name": "display_name",
  "instructions": "instructions",
  "type": "bundle",
  "updated_at": "2019-12-27T18:11:19.117Z"
}
```

## Update Bundle

**POST** `/v1/organizations/claude_tag/bundles/{bundle_id}`

Change a Bundle's name, description, or instructions. The update is partial: a field you leave out is unchanged. To clear `description` or `instructions`, send null or an empty string. If two updates conflict, the later one wins.

Sessions that start after the change use the new instructions; sessions already running keep the ones they started with. Some Bundles are managed in claude.ai, and updating one of them returns HTTP status 400.
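
A single request can set one field, clear another, and leave a third alone. The following minimal sketch shows all three cases, assuming `curl` and `jq` are installed and `ANTHROPIC_API_KEY` is set. The function name `rename_and_clear_description` is hypothetical.

```bash
# Hypothetical helper. Usage: rename_and_clear_description BUNDLE_ID NEW_NAME
rename_and_clear_description() {
  local payload
  # display_name is set, description is cleared with null, and
  # instructions is left out, so it keeps its current value.
  payload=$(jq -cn --arg name "$2" '{display_name: $name, description: null}')
  curl -sS --fail "https://api.anthropic.com/v1/organizations/claude_tag/bundles/$1" \
    -H 'Content-Type: application/json' \
    -H 'anthropic-version: 2026-10-21' \
    -H 'anthropic-beta: experimental-claude-tag-2026-10-21' \
    -H "Authorization: Bearer $ANTHROPIC_API_KEY" \
    -d "$payload"
}
```

Building the body with `jq --arg` escapes any quotes or backslashes in the name.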

### Path parameters

- `bundle_id: string`

  The Bundle's identifier, starting with `capp_`.

### Headers

- `"anthropic-version": optional string`

  The version of the Claude API you want to use.

  Read more about [versioning and our version history](https://platform.claude.com/docs/en/api/versioning?sdk=http).

- `"anthropic-beta": optional array of AnthropicBeta`

  This endpoint is in beta: requests must send `experimental-claude-tag-2026-10-21` in this header.

### Body parameters

- `description: optional string or null`

  What the Bundle is for, up to 2,000 bytes (UTF-8). Leading and trailing white space is removed. Null or blank clears it.

- `display_name: optional string`

  The Bundle's name: a single line of up to 200 bytes (UTF-8) that is not blank. Another Bundle can have the same name.

- `instructions: optional string or null`

  Instructions for Claude, up to 10,000 bytes (UTF-8), added to the instructions of every session that can use the Bundle. Null or an empty string clears them.
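
Multi-line instructions are often easier to keep in a file. One way to send them is sketched here, assuming the file is UTF-8, `curl` and `jq` are installed, and `ANTHROPIC_API_KEY` is set. The function name `set_instructions_from_file` is hypothetical.

```bash
# Hypothetical helper. Usage: set_instructions_from_file BUNDLE_ID FILE
# Assumes FILE is UTF-8 encoded.
set_instructions_from_file() {
  local payload
  if [ $(( $(wc -c < "$2") )) -gt 10000 ]; then
    echo 'instructions exceed 10,000 bytes' >&2
    return 1
  fi
  # -R reads raw text and -s reads the whole file as one JSON string.
  payload=$(jq -Rsc '{instructions: .}' < "$2")
  curl -sS --fail "https://api.anthropic.com/v1/organizations/claude_tag/bundles/$1" \
    -H 'Content-Type: application/json' \
    -H 'anthropic-version: 2026-10-21' \
    -H 'anthropic-beta: experimental-claude-tag-2026-10-21' \
    -H "Authorization: Bearer $ANTHROPIC_API_KEY" \
    -d "$payload"
}
```

An empty file produces an empty string, which clears the instructions.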

### Returns

- `BetaClaudeTagBundle object`

  A named set of resources that Claude can access in a Slack channel or workspace: connectors, Plugins, repositories, credentials, and domains. You can create and edit a Bundle in claude.ai or through this API. You can change its connectors or delete the Bundle only in claude.ai.

  - `type: "bundle"`

  - `id: string`

    The Bundle's identifier. Starts with `capp_`.

  - `created_at: string`

    Time the Bundle was created.

    format: date-time

  - `description: string or null`

    What the Bundle is for. Null when it has none.

  - `display_name: string`

    The Bundle's name. Always set.

  - `instructions: string or null`

    Instructions for Claude, added to the instructions of every session that can use the Bundle. Null when it has none.

  - `updated_at: string`

    Time of the last change to the Bundle.

    format: date-time

### Errors

Any method can also return the general [HTTP errors](https://platform.claude.com/docs/en/api/errors?sdk=http).

Each code below is the value of `error.details.error_code` in the response body.

- `bundle_attachment_not_supported` (HTTP status 400)

  The Bundle has an attachment this API does not support editing, so the Bundle can be changed only in claude.ai.

- `bundle_on_call` (HTTP status 400)

  This Bundle is managed in claude.ai and can't be changed through the API.

- `cmek_not_ruled_out` (HTTP status 400)

  The request is not supported for an organization that may use customer-managed encryption keys.

- `cmek_operation_unsupported` (HTTP status 400)

  The request is not supported for an organization that uses customer-managed encryption keys.

- `api_key_scope_missing` (HTTP status 403)

  The API key lacks the scope the request needs: `read:claude_tag` for a read, `write:claude_tag` for a change.

- `claude_tag_writes_not_enabled` (HTTP status 403)

  Changes through the Claude Tag API are not enabled for the organization.

- `compliance_configuration_restricted` (HTTP status 403)

  The organization's compliance configuration does not let Claude Tag store anything new.

- `organization_level_scoped_api_key_required` (HTTP status 403)

  The credential is not a scoped API key that is bound at the organization level.

- `remote_sessions_not_enabled` (HTTP status 403)

  Remote sessions are not enabled for the organization.

- `slack_channel_set_up_settings_conflict` (HTTP status 409)

  The request set up the channel, but something else then changed or removed it. None of `settings` was stored.

### Example

```bash
curl "https://api.anthropic.com/v1/organizations/claude_tag/bundles/$BUNDLE_ID" \
    -H 'Content-Type: application/json' \
    -H 'anthropic-version: 2026-10-21' \
    -H 'anthropic-beta: experimental-claude-tag-2026-10-21' \
    -H "Authorization: Bearer $ANTHROPIC_API_KEY" \
    -d '{}'
```

#### Response (200)

```json
{
  "id": "id",
  "created_at": "2019-12-27T18:11:19.117Z",
  "description": "description",
  "display_name": "display_name",
  "instructions": "instructions",
  "type": "bundle",
  "updated_at": "2019-12-27T18:11:19.117Z"
}
```

## Domain types

### Beta Claude Tag Bundle

- `BetaClaudeTagBundle object`

  A named set of resources that Claude can access in a Slack channel or workspace: connectors, Plugins, repositories, credentials, and domains. You can create and edit a Bundle in claude.ai or through this API. You can change its connectors or delete the Bundle only in claude.ai.

  - `type: "bundle"`

  - `id: string`

    The Bundle's identifier. Starts with `capp_`.

  - `created_at: string`

    Time the Bundle was created.

    format: date-time

  - `description: string or null`

    What the Bundle is for. Null when it has none.

  - `display_name: string`

    The Bundle's name. Always set.

  - `instructions: string or null`

    Instructions for Claude, added to the instructions of every session that can use the Bundle. Null when it has none.

  - `updated_at: string`

    Time of the last change to the Bundle.

    format: date-time

## Bundles › Plugins

### Get Bundle Plugins

**GET** `/v1/organizations/claude_tag/bundles/{bundle_id}/plugins`

Get the identifiers of the Plugins a Bundle holds.

#### Path parameters

- `bundle_id: string`

  The Bundle's identifier, starting with `capp_`.

#### Headers

- `"anthropic-version": optional string`

  The version of the Claude API you want to use.

  Read more about [versioning and our version history](https://platform.claude.com/docs/en/api/versioning?sdk=http).

- `"anthropic-beta": optional array of AnthropicBeta`

  This endpoint is in beta: requests must send `experimental-claude-tag-2026-10-21` in this header.

#### Returns

- `BetaClaudeTagBundlePlugins object`

  The Plugins a Bundle holds, which load in the sessions that can use the Bundle.

  - `type: "bundle_plugins"`

  - `bundle_id: string`

    The Bundle's identifier. Starts with `capp_`.

  - `plugin_ids: array of string`

    The Plugins' identifiers, in the order the Bundle holds them. Each starts with `plugin_`, although an entry added in claude.ai can have another form. Empty when the Bundle holds no Plugins.
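
A client should not assume that every entry has the `plugin_` prefix. This minimal sketch lists the entries that have another form, assuming `jq` is installed. The function name `non_prefixed_plugin_ids` is hypothetical.

```bash
# Hypothetical helper: read a bundle_plugins response on stdin and print,
# one per line, the entries that do not start with "plugin_".
non_prefixed_plugin_ids() {
  jq -r '.plugin_ids[] | select(startswith("plugin_") | not)'
}
```

It prints nothing when the list is empty or every entry has the prefix.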

#### Errors

Any method can also return the general [HTTP errors](https://platform.claude.com/docs/en/api/errors?sdk=http).

Each code below is the value of `error.details.error_code` in the response body.

- `api_key_scope_missing` (HTTP status 403)

  The API key lacks the scope the request needs: `read:claude_tag` for a read, `write:claude_tag` for a change.

- `claude_tag_writes_not_enabled` (HTTP status 403)

  Changes through the Claude Tag API are not enabled for the organization.

- `compliance_configuration_restricted` (HTTP status 403)

  The organization's compliance configuration does not let Claude Tag store anything new.

- `organization_level_scoped_api_key_required` (HTTP status 403)

  The credential is not a scoped API key that is bound at the organization level.

#### Example

```bash
curl "https://api.anthropic.com/v1/organizations/claude_tag/bundles/$BUNDLE_ID/plugins" \
    -H 'anthropic-version: 2026-10-21' \
    -H 'anthropic-beta: experimental-claude-tag-2026-10-21' \
    -H "Authorization: Bearer $ANTHROPIC_API_KEY"
```

##### Response (200)

```json
{
  "bundle_id": "capp_011CZkZjLP1cWxj5EtMmdgbq",
  "plugin_ids": [
    "plugin_01JyHfbRkZvD1gW7oTqXc3Ne"
  ],
  "type": "bundle_plugins"
}
```

### Update Bundle Plugins

**POST** `/v1/organizations/claude_tag/bundles/{bundle_id}/plugins`

Replace the Plugins a Bundle holds. `plugin_ids` replaces the whole list: null or an empty list clears it, and leaving the field out changes nothing. Each Plugin the update adds must be available to the organization; a Plugin the Bundle already holds can always be kept. If two updates conflict, the later one wins. Some Bundles are managed in claude.ai, and updating one of them returns HTTP status 400.
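
Because the update replaces the whole list, adding one Plugin means reading the current list, appending to it, and sending it back. This is a minimal read-modify-write sketch, assuming `curl` and `jq` are installed and `ANTHROPIC_API_KEY` is set. The function name `add_bundle_plugin` is hypothetical.

```bash
# Hypothetical helper. Usage: add_bundle_plugin BUNDLE_ID PLUGIN_ID
add_bundle_plugin() {
  local url="https://api.anthropic.com/v1/organizations/claude_tag/bundles/$1/plugins"
  local current payload

  current=$(curl -sS --fail "$url" \
    -H 'anthropic-version: 2026-10-21' \
    -H 'anthropic-beta: experimental-claude-tag-2026-10-21' \
    -H "Authorization: Bearer $ANTHROPIC_API_KEY") || return 1

  # Keep existing entries in order; append the id only if it is not present.
  payload=$(printf '%s' "$current" | jq -c --arg p "$2" \
    '{plugin_ids: (if any(.plugin_ids[]; . == $p)
                   then .plugin_ids
                   else .plugin_ids + [$p] end)}')

  curl -sS --fail "$url" \
    -H 'Content-Type: application/json' \
    -H 'anthropic-version: 2026-10-21' \
    -H 'anthropic-beta: experimental-claude-tag-2026-10-21' \
    -H "Authorization: Bearer $ANTHROPIC_API_KEY" \
    -d "$payload"
}
```

The two requests are not atomic. Since the later update wins, a change someone else makes between the read and the write is overwritten.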

#### Path parameters

- `bundle_id: string`

  The Bundle's identifier, starting with `capp_`.

#### Headers

- `"anthropic-version": optional string`

  The version of the Claude API you want to use.

  Read more about [versioning and our version history](https://platform.claude.com/docs/en/api/versioning?sdk=http).

- `"anthropic-beta": optional array of AnthropicBeta`

  This endpoint is in beta: requests must send `experimental-claude-tag-2026-10-21` in this header.

#### Body parameters

- `plugin_ids: optional array of string or null`

  The complete list of Plugins the Bundle should hold, replacing the current list. Each entry the update adds must be an identifier starting with `plugin_`; entries the Bundle already holds can be sent back as they are. If the update adds an entry, the list can hold at most 200 distinct entries. Null or an empty list clears it.
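
The prefix rule and the 200-entry limit apply only when the update adds an entry. A minimal client-side check might look like this, assuming `jq` is installed and both lists are passed as JSON arrays of strings. The function name `check_plugin_update` is hypothetical, and it cannot tell whether a Plugin is available to the organization.

```bash
# Hypothetical helper. Usage: check_plugin_update CURRENT_JSON DESIRED_JSON
# Exits 0 when the desired list passes the prefix and size rules.
check_plugin_update() {
  # $added holds the entries in the desired list that the Bundle lacks.
  # -e makes jq exit with a nonzero status when the result is false.
  jq -n -e --argjson current "$1" --argjson desired "$2" '
    ($desired - $current) as $added
    | ($added | length) == 0
      or (($added | all(startswith("plugin_")))
          and ($desired | unique | length) <= 200)
  ' > /dev/null
}
```

An update that only keeps, reorders, or removes entries passes regardless of list size.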

#### Returns

- `BetaClaudeTagBundlePlugins object`

  The Plugins a Bundle holds, which load in the sessions that can use the Bundle.

  - `type: "bundle_plugins"`

  - `bundle_id: string`

    The Bundle's identifier. Starts with `capp_`.

  - `plugin_ids: array of string`

    The Plugins' identifiers, in the order the Bundle holds them. Each starts with `plugin_`, although an entry added in claude.ai can have another form. Empty when the Bundle holds no Plugins.

#### Errors

Any method can also return the general [HTTP errors](https://platform.claude.com/docs/en/api/errors?sdk=http).

Each code below is the value of `error.details.error_code` in the response body.

- `bundle_attachment_not_supported` (HTTP status 400)

  The Bundle has an attachment this API does not support editing, so the Bundle can be changed only in claude.ai.

- `bundle_on_call` (HTTP status 400)

  This Bundle is managed in claude.ai and can't be changed through the API.

- `cmek_not_ruled_out` (HTTP status 400)

  The request is not supported for an organization that may use customer-managed encryption keys.

- `cmek_operation_unsupported` (HTTP status 400)

  The request is not supported for an organization that uses customer-managed encryption keys.

- `plugin_limit_exceeded` (HTTP status 400)

  The update adds an entry, and the list would hold more distinct entries than the limit.

- `plugin_not_available` (HTTP status 400)

  The update adds a Plugin that is not available to the organization.

- `api_key_scope_missing` (HTTP status 403)

  The API key lacks the scope the request needs: `read:claude_tag` for a read, `write:claude_tag` for a change.

- `claude_tag_writes_not_enabled` (HTTP status 403)

  Changes through the Claude Tag API are not enabled for the organization.

- `compliance_configuration_restricted` (HTTP status 403)

  The organization's compliance configuration does not let Claude Tag store anything new.

- `organization_level_scoped_api_key_required` (HTTP status 403)

  The credential is not a scoped API key that is bound at the organization level.

- `remote_sessions_not_enabled` (HTTP status 403)

  Remote sessions are not enabled for the organization.

- `slack_channel_set_up_settings_conflict` (HTTP status 409)

  The request set up the channel, and something else then changed or removed it. None of `settings` was stored.
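
Several of these errors share an HTTP status, so a client may find it more useful to branch on `error.details.error_code`. The sketch below shows one way to do that. The helpers `error_code` and `plugin_error_hint`, the hint wording, and the trimmed response body are illustrative assumptions, not API output.

```bash
# Hypothetical helper: read an error body on stdin and print its error_code value.
# Assumption: the body has a single "error_code" key; a real JSON parser is safer.
error_code() {
  sed -n 's/.*"error_code"[[:space:]]*:[[:space:]]*"\([^"]*\)".*/\1/p' | head -n 1
}

# Hypothetical helper: map a few of the listed codes to a suggested next step.
plugin_error_hint() {
  case "$1" in
    plugin_limit_exceeded) echo "send at most 200 distinct entries" ;;
    plugin_not_available) echo "remove Plugins the organization cannot use" ;;
    bundle_on_call|bundle_attachment_not_supported) echo "change this Bundle in claude.ai" ;;
    api_key_scope_missing) echo "use a key with write:claude_tag" ;;
    *) echo "unhandled code: $1" ;;
  esac
}

# Illustrative body, trimmed to the field of interest.
body='{"error":{"details":{"error_code":"bundle_on_call"}}}'
plugin_error_hint "$(printf '%s\n' "$body" | error_code)"   # change this Bundle in claude.ai
```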

#### Example

```bash
curl https://api.anthropic.com/v1/organizations/claude_tag/bundles/$BUNDLE_ID/plugins \
    -H 'Content-Type: application/json' \
    -H 'anthropic-version: 2026-10-21' \
    -H 'anthropic-beta: experimental-claude-tag-2026-10-21' \
    -H "Authorization: Bearer $ANTHROPIC_API_KEY" \
    -d '{
          "plugin_ids": [
            "plugin_01JyHfbRkZvD1gW7oTqXc3Ne"
          ]
        }'
```

##### Response (200)

```json
{
  "bundle_id": "capp_011CZkZjLP1cWxj5EtMmdgbq",
  "plugin_ids": [
    "plugin_01JyHfbRkZvD1gW7oTqXc3Ne"
  ],
  "type": "bundle_plugins"
}
```

## Bundles › Repositories

### Get Bundle Repositories

**GET** `/v1/organizations/claude_tag/bundles/{bundle_id}/repositories`

Get the GitHub repositories a Bundle grants Claude write access or read-only access to, listed by their current names. The response omits access to a personal account's repositories and access that Claude's GitHub App cannot currently use.

#### Path parameters

- `bundle_id: string`

  The Bundle's identifier, starting with `capp_`.

#### Headers

- `"anthropic-version": optional string`

  The version of the Claude API you want to use.

  Read more about versioning and our version history [here](https://platform.claude.com/docs/en/api/versioning?sdk=http).

- `"anthropic-beta": optional array of AnthropicBeta`

  This endpoint is in beta: requests must send `experimental-claude-tag-2026-10-21` in this header.

  - `string`

  - `"computer-use-2024-10-22"`

  - `"computer-use-2025-01-24"`

  - `"output-128k-2025-02-19"`

  - `"mcp-client-2025-04-04"`

  - `"mcp-client-2025-11-20"`

  - `"dev-full-thinking-2025-05-14"`

  - `"interleaved-thinking-2025-05-14"`

  - `"code-execution-2025-05-22"`

  - `"context-1m-2025-08-07"`

  - `"context-management-2025-06-27"`

  - `"model-context-window-exceeded-2025-08-26"`

  - `"fast-mode-2026-02-01"`

  - `"output-300k-2026-03-24"`

  - `"user-profiles-2026-03-24"`

  - `"user-profiles-2026-08-18"`

  - `"user-profiles-2026-09-04"`

  - `"advisor-tool-2026-03-01"`

  - `"managed-agents-2026-04-01"`

  - `"dreaming-2026-04-21"`

  - `"thinking-token-count-2026-05-13"`

  - `"server-side-fallback-2026-06-01"`

  - `"server-side-fallback-2026-07-01"`

  - `"fallback-credit-2026-06-01"`

  - `"fallback-credit-2026-07-01"`

  - `"agent-memory-2026-07-22"`

  - `"mid-conversation-tool-changes-2026-07-01"`

  - `"compact-2026-01-12"`

  - `"computer-use-2025-11-24"`

  - `"mcp-tunnels-2026-06-22"`

  - `"structured-outputs-2025-11-13"`

  - `"task-budgets-2026-03-13"`

  - `"thinking-display-updates-2026-08-18"`

  - `"mid-conversation-output-config-2026-07-01"`

  - `"thinking-binding-controls-2026-08-01"`

  - `"mid-conversation-system-clear-at-2026-08-21"`

  - `"compact-2026-09-04"`

  - `"inline-tools-2026-09-15"`

  - `"mcp-client-2026-09-15"`

  - `"ce-plugins-2026-09-01"`

  - `"spend-limit-reads-2026-09-26"`

  - `"telemetry-destinations-2026-08-11"`

  - `"webhooks-2026-10-07"`

  - `"admin-user-sign-out-2026-10-08"`

  - `"message-threads-2026-08-12"`

  - `"analytics-usage-cost-2026-08-24"`

  - `"experimental-claude-tag-2026-10-21"`

  - `"admin-ip-allowlist-2026-10-22"`

  - `"ce-claude-code-managed-settings-2026-10-06"`

  - `"ce-connectors-2026-09-16"`

  - `"ce-project-tags-2026-10-09"`

  - `"efs-2026-10-01"`

  - `"google-managed-data-controls-2026-09-01"`

  - `"mcp-client-2026-11-21"`

  - `"platform-efs-attestation-2026-11-05"`

  - `"resumption-2026-10-08"`

  - `"thinking-display-titles-2026-12-01"`

  - `"user-profiles-billing-2026-10-01"`

#### Returns

- `BetaClaudeTagBundleRepositories object`

  The GitHub repositories a Bundle grants Claude write access or read-only access to.

  - `type: "bundle_repositories"`

  - `bundle_id: string`

    The Bundle's identifier, starting with `capp_`.

  - `read_only_repositories: array of string`

    The repositories with read-only access, spelled and sorted like `repositories`. A repository with write access appears only in `repositories`.

  - `repositories: array of string`

    The repositories with write access. Each entry has the form `owner/repo`, or `owner/*` for every repository Claude's GitHub App reaches in that GitHub organization, and is prefixed with `host/` on a GitHub Enterprise host. Entries use GitHub's current spelling, and the list is sorted by code point after lowercasing.
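
Reproducing this order locally can make it easier to compare a desired list with a response. A minimal sketch follows, assuming ASCII names. The helper `sort_repos` and the entry `Acme/Docs` are hypothetical.

```bash
# Hypothetical helper: sort entries by code point after lowercasing, keeping their spelling.
# Assumption: names are ASCII, so byte order in the C locale equals code point order.
sort_repos() {
  local repo
  for repo in "$@"; do
    # Emit "lowercased key<TAB>original spelling".
    printf '%s\t%s\n' "$(printf '%s' "$repo" | tr '[:upper:]' '[:lower:]')" "$repo"
  done | LC_ALL=C sort -t "$(printf '\t')" -k1,1 | cut -f2
}

sort_repos acme/api 'acme-labs/*' Acme/Docs
# acme-labs/*
# acme/api
# Acme/Docs
```

`acme-labs/*` comes first because `-` (U+002D) precedes `/` (U+002F). The sketch avoids `sort -f` because it folds to uppercase, which would place `_` after letters instead of before them.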

#### Errors

Any method can also return the general [HTTP errors](https://platform.claude.com/docs/en/api/errors?sdk=http).

Each code below is the value of `error.details.error_code` in the response body.

- `api_key_scope_missing` (HTTP status 403)

  The API key lacks the scope the request needs: `read:claude_tag` for a read, `write:claude_tag` for a change.

- `claude_tag_writes_not_enabled` (HTTP status 403)

  Changes through the Claude Tag API are not enabled for the organization.

- `compliance_configuration_restricted` (HTTP status 403)

  The organization's compliance configuration does not let Claude Tag store anything new.

- `organization_level_scoped_api_key_required` (HTTP status 403)

  The credential is not a scoped API key that is bound at the organization level.

#### Example

```bash
curl https://api.anthropic.com/v1/organizations/claude_tag/bundles/$BUNDLE_ID/repositories \
    -H 'anthropic-version: 2026-10-21' \
    -H 'anthropic-beta: experimental-claude-tag-2026-10-21' \
    -H "Authorization: Bearer $ANTHROPIC_API_KEY"
```

##### Response (200)

```json
{
  "bundle_id": "capp_011CZkZjLP1cWxj5EtMmdgbq",
  "read_only_repositories": [
    "acme/docs"
  ],
  "repositories": [
    "acme/api",
    "acme-labs/*"
  ],
  "type": "bundle_repositories"
}
```

### Update Bundle Repositories

**POST** `/v1/organizations/claude_tag/bundles/{bundle_id}/repositories`

Replace the GitHub repositories a Bundle grants Claude write access or read-only access to. An omitted list is left unchanged; null or an empty list clears it. To move a repository from one list to the other, send both lists. Each entry that a list does not already hold must be available to the organization.

Access that a read does not return is left as it is, with one exception: adding `owner/*` removes access to any repository that Claude's GitHub App no longer reaches in that GitHub organization. The later of two updates wins. Some Bundles are managed in claude.ai, and updating one returns 400.
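
As a sketch of such a move, suppose a Bundle grants read-only access to `acme/docs` and write access to `acme/api` and `acme-labs/*` (an assumed starting state). Granting write access to `acme/docs` would then mean sending both complete lists in one request. The function name `move_docs_to_write` is hypothetical.

```bash
# Hypothetical helper: move acme/docs from the read-only list to the write list.
# Assumption: acme/docs is the Bundle's only read-only repository, so that list becomes empty.
move_docs_to_write() {
  curl "https://api.anthropic.com/v1/organizations/claude_tag/bundles/$BUNDLE_ID/repositories" \
      -H 'Content-Type: application/json' \
      -H 'anthropic-version: 2026-10-21' \
      -H 'anthropic-beta: experimental-claude-tag-2026-10-21' \
      -H "Authorization: Bearer $ANTHROPIC_API_KEY" \
      -d '{"read_only_repositories":[],"repositories":["acme-labs/*","acme/api","acme/docs"]}'
}
```

Since the later update wins, reading the current lists just before sending should narrow the window for overwriting someone else's change.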

#### Path parameters

- `bundle_id: string`

  The Bundle's identifier, starting with `capp_`.

#### Headers

- `"anthropic-version": optional string`

  The version of the Claude API you want to use.

  Read more about versioning and our version history [here](https://platform.claude.com/docs/en/api/versioning?sdk=http).

- `"anthropic-beta": optional array of AnthropicBeta`

  This endpoint is in beta: requests must send `experimental-claude-tag-2026-10-21` in this header.

  - `string`

  - `"computer-use-2024-10-22"`

  - `"computer-use-2025-01-24"`

  - `"output-128k-2025-02-19"`

  - `"mcp-client-2025-04-04"`

  - `"mcp-client-2025-11-20"`

  - `"dev-full-thinking-2025-05-14"`

  - `"interleaved-thinking-2025-05-14"`

  - `"code-execution-2025-05-22"`

  - `"context-1m-2025-08-07"`

  - `"context-management-2025-06-27"`

  - `"model-context-window-exceeded-2025-08-26"`

  - `"fast-mode-2026-02-01"`

  - `"output-300k-2026-03-24"`

  - `"user-profiles-2026-03-24"`

  - `"user-profiles-2026-08-18"`

  - `"user-profiles-2026-09-04"`

  - `"advisor-tool-2026-03-01"`

  - `"managed-agents-2026-04-01"`

  - `"dreaming-2026-04-21"`

  - `"thinking-token-count-2026-05-13"`

  - `"server-side-fallback-2026-06-01"`

  - `"server-side-fallback-2026-07-01"`

  - `"fallback-credit-2026-06-01"`

  - `"fallback-credit-2026-07-01"`

  - `"agent-memory-2026-07-22"`

  - `"mid-conversation-tool-changes-2026-07-01"`

  - `"compact-2026-01-12"`

  - `"computer-use-2025-11-24"`

  - `"mcp-tunnels-2026-06-22"`

  - `"structured-outputs-2025-11-13"`

  - `"task-budgets-2026-03-13"`

  - `"thinking-display-updates-2026-08-18"`

  - `"mid-conversation-output-config-2026-07-01"`

  - `"thinking-binding-controls-2026-08-01"`

  - `"mid-conversation-system-clear-at-2026-08-21"`

  - `"compact-2026-09-04"`

  - `"inline-tools-2026-09-15"`

  - `"mcp-client-2026-09-15"`

  - `"ce-plugins-2026-09-01"`

  - `"spend-limit-reads-2026-09-26"`

  - `"telemetry-destinations-2026-08-11"`

  - `"webhooks-2026-10-07"`

  - `"admin-user-sign-out-2026-10-08"`

  - `"message-threads-2026-08-12"`

  - `"analytics-usage-cost-2026-08-24"`

  - `"experimental-claude-tag-2026-10-21"`

  - `"admin-ip-allowlist-2026-10-22"`

  - `"ce-claude-code-managed-settings-2026-10-06"`

  - `"ce-connectors-2026-09-16"`

  - `"ce-project-tags-2026-10-09"`

  - `"efs-2026-10-01"`

  - `"google-managed-data-controls-2026-09-01"`

  - `"mcp-client-2026-11-21"`

  - `"platform-efs-attestation-2026-11-05"`

  - `"resumption-2026-10-08"`

  - `"thinking-display-titles-2026-12-01"`

  - `"user-profiles-billing-2026-10-01"`

#### Body parameters

- `read_only_repositories: optional array of string or null`

  The complete list of repositories with read-only access. Each entry the update adds must have the form `owner/repo`. Order and letter case are ignored. If the update adds an entry, the list can hold at most 1,000 distinct entries. Null or an empty list clears it.

- `repositories: optional array of string or null`

  The complete list of repositories with write access, in the forms a read returns. Order and letter case are ignored. If the update adds an entry, the list can hold at most 1,000 distinct entries. Null or an empty list clears it.
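
A client could check a list against the 1,000-entry limit before sending it. This sketch assumes that entries differing only in letter case count once, which seems to follow from case being ignored. The helpers `distinct_count` and `within_limit` are hypothetical.

```bash
# Hypothetical helper: count distinct entries.
# Assumption: entries that differ only in letter case count as one.
distinct_count() {
  if [ "$#" -eq 0 ]; then
    echo 0
    return 0
  fi
  printf '%s\n' "$@" | tr '[:upper:]' '[:lower:]' | LC_ALL=C sort -u | wc -l | tr -d ' '
}

# Hypothetical helper: succeed when the list has at most 1,000 distinct entries.
within_limit() {
  [ "$(distinct_count "$@")" -le 1000 ]
}

distinct_count acme/api Acme/API 'acme-labs/*'   # 2
```

The limit applies only when the update adds an entry, so this check is unnecessary for an update that only removes entries.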

#### Returns

- `BetaClaudeTagBundleRepositories object`

  The GitHub repositories a Bundle grants Claude write access or read-only access to.

  - `type: "bundle_repositories"`

  - `bundle_id: string`

    The Bundle's identifier, starting with `capp_`.

  - `read_only_repositories: array of string`

    The repositories with read-only access, spelled and sorted like `repositories`. A repository with write access appears only in `repositories`.

  - `repositories: array of string`

    The repositories with write access. Each entry has the form `owner/repo`, or `owner/*` for every repository Claude's GitHub App reaches in that GitHub organization, and is prefixed with `host/` on a GitHub Enterprise host. Entries use GitHub's current spelling, and the list is sorted by code point after lowercasing.

#### Errors

Any method can also return the general [HTTP errors](https://platform.claude.com/docs/en/api/errors?sdk=http).

Each code below is the value of `error.details.error_code` in the response body.

- `bundle_attachment_not_supported` (HTTP status 400)

  The Bundle has an attachment this API does not support editing, so the Bundle can be changed only in claude.ai.

- `bundle_on_call` (HTTP status 400)

  This Bundle is managed in claude.ai and can't be changed through the API.

- `cmek_not_ruled_out` (HTTP status 400)

  The request is not supported for an organization that may use customer-managed encryption keys.

- `cmek_operation_unsupported` (HTTP status 400)

  The request is not supported for an organization that uses customer-managed encryption keys.

- `repository_limit_exceeded` (HTTP status 400)

  The update adds an entry, and the request or the Bundle would hold more entries than the limit.

- `repository_not_available` (HTTP status 400)

  An added entry does not match anything available to the organization.

- `repository_read_only` (HTTP status 400)

  An entry added to `repositories` would raise read-only access that the Bundle grants to write access, and the request omits `read_only_repositories`.

- `repository_renamed` (HTTP status 400)

  An added entry is a former name of a repository that is available to the organization.

- `repository_writable` (HTTP status 400)

  An entry added to `read_only_repositories` names a repository that the Bundle grants write access to, and the request omits `repositories`.

- `api_key_scope_missing` (HTTP status 403)

  The API key lacks the scope the request needs: `read:claude_tag` for a read, `write:claude_tag` for a change.

- `claude_tag_writes_not_enabled` (HTTP status 403)

  Changes through the Claude Tag API are not enabled for the organization.

- `compliance_configuration_restricted` (HTTP status 403)

  The organization's compliance configuration does not let Claude Tag store anything new.

- `organization_level_scoped_api_key_required` (HTTP status 403)

  The credential is not a scoped API key that is bound at the organization level.

- `remote_sessions_not_enabled` (HTTP status 403)

  Remote sessions are not enabled for the organization.

- `slack_channel_set_up_settings_conflict` (HTTP status 409)

  The request set up the channel, and something else then changed or removed it. None of `settings` was stored.
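
`repository_read_only` and `repository_writable` both arise when a request sends one list and omits the other. A rough preflight check is sketched below. The helper `predict_conflict` is hypothetical, and it compares exact names only (ignoring case), so it does not account for `owner/*` entries and the API's answer remains authoritative.

```bash
# Hypothetical helper: guess the error for an update that sends only one list.
#   $1  name of the list being sent
#   $2  entry being added to it
#   $3  current entries of the omitted list, one per line
# Assumption: exact, case-insensitive name matching; owner/* is not expanded.
predict_conflict() {
  if printf '%s\n' "$3" | grep -qixF -- "$2"; then
    case "$1" in
      repositories) echo repository_read_only ;;
      read_only_repositories) echo repository_writable ;;
    esac
  else
    echo none
  fi
}

predict_conflict repositories acme/docs "acme/docs"   # repository_read_only
```

When a conflict is predicted, sending both lists in the same request should avoid it.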

#### Example

```bash
curl https://api.anthropic.com/v1/organizations/claude_tag/bundles/$BUNDLE_ID/repositories \
    -H 'Content-Type: application/json' \
    -H 'anthropic-version: 2026-10-21' \
    -H 'anthropic-beta: experimental-claude-tag-2026-10-21' \
    -H "Authorization: Bearer $ANTHROPIC_API_KEY" \
    -d '{
          "read_only_repositories": [
            "acme/docs"
          ],
          "repositories": [
            "acme/api",
            "acme-labs/*"
          ]
        }'
```

##### Response (200)

```json
{
  "bundle_id": "capp_011CZkZjLP1cWxj5EtMmdgbq",
  "read_only_repositories": [
    "acme/docs"
  ],
  "repositories": [
    "acme/api",
    "acme-labs/*"
  ],
  "type": "bundle_repositories"
}
```

## Bundles › Credentials

### List Bundle Credentials

**GET** `/v1/organizations/claude_tag/bundles/{bundle_id}/credentials`

List the credentials a Bundle holds, newest first by `created_at`. No secret is returned.

#### Path parameters

- `bundle_id: string`

  The Bundle's identifier, starting with `capp_`.

#### Query parameters

- `limit: optional number`

  Number of items to return per page, between 1 and 100. Defaults to 20.

  format: int32, maximum: 100

- `page: optional string`

  Opaque cursor from a previous response's `next_page`.
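
These two parameters can be combined to read every page: pass each response's `next_page` back as `page` until it is null. A minimal sketch follows. The function name `list_credentials` is hypothetical, and the `sed` extraction assumes the cursor contains no escaped quotes.

```bash
# Hypothetical helper: print each page of credentials as returned by the API.
list_credentials() {
  local page="" body
  while :; do
    # Build the query string; the first request has no cursor.
    set -- --data-urlencode "limit=100"
    if [ -n "$page" ]; then
      set -- "$@" --data-urlencode "page=$page"
    fi
    body=$(curl -sS --fail -G \
        "https://api.anthropic.com/v1/organizations/claude_tag/bundles/$BUNDLE_ID/credentials" \
        -H 'anthropic-version: 2026-10-21' \
        -H 'anthropic-beta: experimental-claude-tag-2026-10-21' \
        -H "Authorization: Bearer $ANTHROPIC_API_KEY" \
        "$@") || return 1
    printf '%s\n' "$body"
    # A null next_page does not match the pattern, so page becomes empty.
    # Assumption: the cursor contains no escaped quotes.
    page=$(printf '%s\n' "$body" |
      sed -n 's/.*"next_page"[[:space:]]*:[[:space:]]*"\([^"]*\)".*/\1/p')
    [ -n "$page" ] || break
  done
}
```

The cursor is opaque, so the sketch URL-encodes it and passes it back without inspecting it.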

#### Headers

- `"anthropic-version": optional string`

  The version of the Claude API you want to use.

  Read more about versioning and our version history [here](https://platform.claude.com/docs/en/api/versioning?sdk=http).

- `"anthropic-beta": optional array of AnthropicBeta`

  This endpoint is in beta: requests must send `experimental-claude-tag-2026-10-21` in this header.

  - `string`

  - `"computer-use-2024-10-22"`

  - `"computer-use-2025-01-24"`

  - `"output-128k-2025-02-19"`

  - `"mcp-client-2025-04-04"`

  - `"mcp-client-2025-11-20"`

  - `"dev-full-thinking-2025-05-14"`

  - `"interleaved-thinking-2025-05-14"`

  - `"code-execution-2025-05-22"`

  - `"context-1m-2025-08-07"`

  - `"context-management-2025-06-27"`

  - `"model-context-window-exceeded-2025-08-26"`

  - `"fast-mode-2026-02-01"`

  - `"output-300k-2026-03-24"`

  - `"user-profiles-2026-03-24"`

  - `"user-profiles-2026-08-18"`

  - `"user-profiles-2026-09-04"`

  - `"advisor-tool-2026-03-01"`

  - `"managed-agents-2026-04-01"`

  - `"dreaming-2026-04-21"`

  - `"thinking-token-count-2026-05-13"`

  - `"server-side-fallback-2026-06-01"`

  - `"server-side-fallback-2026-07-01"`

  - `"fallback-credit-2026-06-01"`

  - `"fallback-credit-2026-07-01"`

  - `"agent-memory-2026-07-22"`

  - `"mid-conversation-tool-changes-2026-07-01"`

  - `"compact-2026-01-12"`

  - `"computer-use-2025-11-24"`

  - `"mcp-tunnels-2026-06-22"`

  - `"structured-outputs-2025-11-13"`

  - `"task-budgets-2026-03-13"`

  - `"thinking-display-updates-2026-08-18"`

  - `"mid-conversation-output-config-2026-07-01"`

  - `"thinking-binding-controls-2026-08-01"`

  - `"mid-conversation-system-clear-at-2026-08-21"`

  - `"compact-2026-09-04"`

  - `"inline-tools-2026-09-15"`

  - `"mcp-client-2026-09-15"`

  - `"ce-plugins-2026-09-01"`

  - `"spend-limit-reads-2026-09-26"`

  - `"telemetry-destinations-2026-08-11"`

  - `"webhooks-2026-10-07"`

  - `"admin-user-sign-out-2026-10-08"`

  - `"message-threads-2026-08-12"`

  - `"analytics-usage-cost-2026-08-24"`

  - `"experimental-claude-tag-2026-10-21"`

  - `"admin-ip-allowlist-2026-10-22"`

  - `"ce-claude-code-managed-settings-2026-10-06"`

  - `"ce-connectors-2026-09-16"`

  - `"ce-project-tags-2026-10-09"`

  - `"efs-2026-10-01"`

  - `"google-managed-data-controls-2026-09-01"`

  - `"mcp-client-2026-11-21"`

  - `"platform-efs-attestation-2026-11-05"`

  - `"resumption-2026-10-08"`

  - `"thinking-display-titles-2026-12-01"`

  - `"user-profiles-billing-2026-10-01"`

#### Returns

- `data: array of BetaClaudeTagBundleCredential`

  Credentials on this page, newest first.

  - `type: "bundle_credential"`

  - `id: string`

    The credential's identifier. Starts with `apc_`.

  - `allowed_hosts: array of string`

    The hosts the credential is sent to. An entry is a hostname, or `*.` followed by a domain, which covers the hosts under that domain and not the domain itself. Never empty.

  - `auth: BetaClaudeTagBundleCredentialAuth`

    How the credential authenticates.

    - `BetaClaudeTagBundleCredentialBearerAuth object`

      The credential sends fixed headers.

      - `type: "bearer"`

      - `headers: array of BetaClaudeTagBundleCredentialHeader`

        The headers it sends. Their values are never returned.

        - `name: string`

          The header's name.

    - `BetaClaudeTagBundleCredentialBasicAuth object`

      The credential sends a username and password by HTTP Basic authentication. Neither is returned.

      - `type: "basic"`

    - `BetaClaudeTagBundleCredentialAnthropicOIDCAuth object`

      A credential of the type `anthropic_oidc`, which is managed in claude.ai.

      - `type: "anthropic_oidc"`

    - `BetaClaudeTagBundleCredentialAWSSigV4Auth object`

      A credential of the type `aws_sigv4`, which is managed in claude.ai.

      - `type: "aws_sigv4"`

    - `BetaClaudeTagBundleCredentialBodyParamAuth object`

      A credential of the type `body_param`, which is managed in claude.ai.

      - `type: "body_param"`

    - `BetaClaudeTagBundleCredentialGCPServiceAccountKeyAuth object`

      An access token that Claude Tag gets with a Google Cloud service-account key.

      - `type: "gcp_service_account_key"`

      - `scope: string`

        The scope of its access tokens.

      - `subject: string or null`

        The email address of the Google Workspace user it acts as. Null when it acts as the service account.

    - `BetaClaudeTagBundleCredentialMCPOAuthAuth object`

      A credential of the type `mcp_oauth`, which is managed in claude.ai.

      - `type: "mcp_oauth"`

    - `BetaClaudeTagBundleCredentialOAuth2AuthorizationCodeAuth object`

      A credential of the type `oauth2_authorization_code`, which is managed in claude.ai.

      - `type: "oauth2_authorization_code"`

    - `BetaClaudeTagBundleCredentialOAuth2ClientCredentialsAuth object`

      A credential of the type `oauth2_client_credentials`, which is managed in claude.ai.

      - `type: "oauth2_client_credentials"`

    - `BetaClaudeTagBundleCredentialOAuth2JWTBearerAuth object`

      An access token that Claude Tag gets with a signed JWT (RFC 7523).

      - `type: "oauth2_jwt_bearer"`

      - `audience: string`

        The JWT's `aud` claim.

      - `issuer: string`

        The JWT's `iss` claim.

      - `jwt_lifetime_seconds: number`

        How many seconds each JWT is valid.

        format: int32

      - `scope: string or null`

        The JWT's `scope` claim. Null when it has none.

      - `subject: string or null`

        The JWT's `sub` claim. Null when it has none.

      - `token_endpoint: string`

        The URL that exchanges the JWT for an access token.

    - `BetaClaudeTagBundleCredentialGCPIAPAuth object`

      A credential of the type `gcp_iap`, which is managed in claude.ai.

      - `type: "gcp_iap"`

  - `bundle_id: string`

    The Bundle's identifier. Starts with `capp_`.

  - `created_at: string`

    Time the credential was created.

    format: date-time

  - `display_name: string`

    The credential's name. Always set.

  - `last_used_at: string or null`

    Time the credential was last sent. Null if it has never been sent. This value can lag behind the most recent use.

    format: date-time

  - `path_prefixes: array of string or null`

    The path prefixes the credential is sent to. Empty when every path is allowed. Null when `read_only` is true.

  - `read_only: boolean`

    True when this API cannot update or delete the credential. Change such a credential in claude.ai instead.

  - `updated_at: string`

    Time of the last change to the credential.

    format: date-time

- `next_page: string or null`

  Cursor for the next page. Null on the last page.
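
The `allowed_hosts` and `path_prefixes` rules above can be approximated locally to see which requests a credential would cover. This is a sketch, not Claude Tag's matcher. The helpers `host_matches` and `path_matches` are hypothetical. A wildcard covers subdomains at any depth.

```bash
# Hypothetical helper: does host $1 match allowed_hosts entry $2?
# "*." covers subdomains at any depth.
host_matches() {
  case "$2" in
    '*.'*)
      # Drop the "*", leaving ".domain", and require at least one character before it.
      case "$1" in ?*"${2#?}") return 0 ;; esac
      return 1
      ;;
    *) [ "$1" = "$2" ] ;;
  esac
}

# Hypothetical helper: does path $1 start with any of the remaining arguments?
# No prefixes means every path is allowed.
path_matches() {
  local req_path="$1" prefix
  shift
  if [ "$#" -eq 0 ]; then
    return 0
  fi
  for prefix in "$@"; do
    case "$req_path" in "$prefix"*) return 0 ;; esac
  done
  return 1
}

if host_matches api.example.com '*.example.com' && path_matches /api/v1/invoices /api/v1/; then
  echo "credential applies"
fi
```

Under these rules `*.example.com` matches `api.example.com` but not `example.com` itself.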

#### Errors

Any method can also return the general [HTTP errors](https://platform.claude.com/docs/en/api/errors?sdk=http).

Each code below is the value of `error.details.error_code` in the response body.

- `api_key_scope_missing` (HTTP status 403)

  The API key lacks the scope the request needs: `read:claude_tag` for a read, `write:claude_tag` for a change.

- `claude_tag_writes_not_enabled` (HTTP status 403)

  Changes through the Claude Tag API are not enabled for the organization.

- `compliance_configuration_restricted` (HTTP status 403)

  The organization's compliance configuration does not let Claude Tag store anything new.

- `organization_level_scoped_api_key_required` (HTTP status 403)

  The credential is not a scoped API key that is bound at the organization level.

#### Example

```bash
curl https://api.anthropic.com/v1/organizations/claude_tag/bundles/$BUNDLE_ID/credentials \
    -H 'anthropic-version: 2026-10-21' \
    -H 'anthropic-beta: experimental-claude-tag-2026-10-21' \
    -H "Authorization: Bearer $ANTHROPIC_API_KEY"
```

##### Response (200)

```json
{
  "data": [
    {
      "id": "apc_01SvpyRQK3nN6eH9uhRA7n1q",
      "allowed_hosts": [
        "api.example.com"
      ],
      "auth": {
        "headers": [
          {
            "name": "Authorization"
          }
        ],
        "type": "bearer"
      },
      "bundle_id": "capp_011CZkZjLP1cWxj5EtMmdgbq",
      "created_at": "2026-12-09T18:00:00Z",
      "display_name": "Internal billing API",
      "last_used_at": null,
      "path_prefixes": [
        "/api/v1/"
      ],
      "read_only": false,
      "type": "bundle_credential",
      "updated_at": "2026-12-09T18:00:00Z"
    }
  ],
  "next_page": "next_page"
}
```

### Create Bundle Credential

**POST** `/v1/organizations/claude_tag/bundles/{bundle_id}/credentials`

Add a credential to a Bundle. Sessions that use the Bundle can then reach the credential's hosts and paths with any HTTP method, and Claude Tag adds the credential to those requests. In an Anthropic-hosted environment, this does not apply to Claude's fetch tool or to API requests and Git operations on GitHub.

The secret is not tested against the service, and no response returns it. You can retry the request after a timeout or a 5xx error: the retry returns 409 if the credential was already stored.
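
One way to use this retry behavior is sketched below. The function name `create_credential`, the three attempts, the 30-second timeout, and the delays are assumptions. A create can return 409 with `credential_already_exists` or `credential_host_in_use`, so the function reads `error.details.error_code` from the error body.

```bash
# Hypothetical helper: POST the JSON body in file $1, retrying timeouts and 5xx responses.
# Reading the body from a file keeps the secret out of the process arguments.
create_credential() {
  local attempt response status code
  for attempt in 1 2 3; do
    response=$(curl -sS -w '\n%{http_code}' --max-time 30 \
        "https://api.anthropic.com/v1/organizations/claude_tag/bundles/$BUNDLE_ID/credentials" \
        -H 'Content-Type: application/json' \
        -H 'anthropic-version: 2026-10-21' \
        -H 'anthropic-beta: experimental-claude-tag-2026-10-21' \
        -H "Authorization: Bearer $ANTHROPIC_API_KEY" \
        --data-binary "@$1") || response=000   # curl failed, for example on a timeout
    status=$(printf '%s\n' "$response" | tail -n 1)
    case "$status" in
      2??) echo "created"; return 0 ;;
      409)
        # credential_already_exists: the Bundle has a credential with the same hosts and paths.
        code=$(printf '%s\n' "$response" | sed '$d' | jq -r '.error.details.error_code')
        if [ "$attempt" -gt 1 ] && [ "$code" = credential_already_exists ]; then echo "already stored"; return 0; fi
        echo "conflict" >&2; return 1
        ;;
      5??|000) if [ "$attempt" -lt 3 ]; then sleep "$attempt"; fi ;;
      *) echo "failed with HTTP $status" >&2; return 1 ;;
    esac
  done
  echo "gave up after 3 attempts" >&2
  return 1
}
```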

#### Path parameters

- `bundle_id: string`

  The Bundle's identifier, starting with `capp_`.

#### Headers

- `"anthropic-version": optional string`

  The version of the Claude API you want to use.

  Read more about versioning and our version history [here](https://platform.claude.com/docs/en/api/versioning?sdk=http).

- `"anthropic-beta": optional array of AnthropicBeta`

  This endpoint is in beta: requests must send `experimental-claude-tag-2026-10-21` in this header.

  - `string`

  - `"computer-use-2024-10-22"`

  - `"computer-use-2025-01-24"`

  - `"output-128k-2025-02-19"`

  - `"mcp-client-2025-04-04"`

  - `"mcp-client-2025-11-20"`

  - `"dev-full-thinking-2025-05-14"`

  - `"interleaved-thinking-2025-05-14"`

  - `"code-execution-2025-05-22"`

  - `"context-1m-2025-08-07"`

  - `"context-management-2025-06-27"`

  - `"model-context-window-exceeded-2025-08-26"`

  - `"fast-mode-2026-02-01"`

  - `"output-300k-2026-03-24"`

  - `"user-profiles-2026-03-24"`

  - `"user-profiles-2026-08-18"`

  - `"user-profiles-2026-09-04"`

  - `"advisor-tool-2026-03-01"`

  - `"managed-agents-2026-04-01"`

  - `"dreaming-2026-04-21"`

  - `"thinking-token-count-2026-05-13"`

  - `"server-side-fallback-2026-06-01"`

  - `"server-side-fallback-2026-07-01"`

  - `"fallback-credit-2026-06-01"`

  - `"fallback-credit-2026-07-01"`

  - `"agent-memory-2026-07-22"`

  - `"mid-conversation-tool-changes-2026-07-01"`

  - `"compact-2026-01-12"`

  - `"computer-use-2025-11-24"`

  - `"mcp-tunnels-2026-06-22"`

  - `"structured-outputs-2025-11-13"`

  - `"task-budgets-2026-03-13"`

  - `"thinking-display-updates-2026-08-18"`

  - `"mid-conversation-output-config-2026-07-01"`

  - `"thinking-binding-controls-2026-08-01"`

  - `"mid-conversation-system-clear-at-2026-08-21"`

  - `"compact-2026-09-04"`

  - `"inline-tools-2026-09-15"`

  - `"mcp-client-2026-09-15"`

  - `"ce-plugins-2026-09-01"`

  - `"spend-limit-reads-2026-09-26"`

  - `"telemetry-destinations-2026-08-11"`

  - `"webhooks-2026-10-07"`

  - `"admin-user-sign-out-2026-10-08"`

  - `"message-threads-2026-08-12"`

  - `"analytics-usage-cost-2026-08-24"`

  - `"experimental-claude-tag-2026-10-21"`

  - `"admin-ip-allowlist-2026-10-22"`

  - `"ce-claude-code-managed-settings-2026-10-06"`

  - `"ce-connectors-2026-09-16"`

  - `"ce-project-tags-2026-10-09"`

  - `"efs-2026-10-01"`

  - `"google-managed-data-controls-2026-09-01"`

  - `"mcp-client-2026-11-21"`

  - `"platform-efs-attestation-2026-11-05"`

  - `"resumption-2026-10-08"`

  - `"thinking-display-titles-2026-12-01"`

  - `"user-profiles-billing-2026-10-01"`

#### Body parameters

- `allowed_hosts: array of string`

  The hosts to send the credential to. 1 to 100 entries. An entry is a hostname, or `*.` followed by a domain.

- `auth: BetaClaudeTagBundleCredentialAuthParam`

  How the credential authenticates.

  - `BetaClaudeTagBundleCredentialBearerAuthParam object`

    Send fixed headers. Each replaces a header of the same name that the session sent.

    - `type: "bearer"`

    - `headers: array of BetaClaudeTagBundleCredentialHeaderParam`

      The headers to send, 1 to 16.

      - `name: string`

        An HTTP header name, up to 128 bytes.

      - `value: string`

        The header's whole value, with any scheme, as in `Bearer sk_...`. Up to 8,192 bytes. Never returned.

  - `BetaClaudeTagBundleCredentialBasicAuthParam object`

    Send a username and password by HTTP Basic authentication.

    - `type: "basic"`

    - `password: string`

      The password, up to 8,192 bytes. It can be empty. Never returned.

    - `username: string`

      The username, 1 to 512 bytes. Never returned.

  - `BetaClaudeTagBundleCredentialGCPServiceAccountKeyAuthParam object`

    Send an access token that Claude Tag gets with a Google Cloud service-account key.

    - `type: "gcp_service_account_key"`

    - `key: string`

      The contents of a Google Cloud service account's JSON key file. Never returned.

    - `scope: string`

      One or more OAuth scopes, separated by spaces.

    - `subject: optional string or null`

      The email address of the Google Workspace user to act as. Null acts as the service account.

  - `BetaClaudeTagBundleCredentialOAuth2JWTBearerAuthParam object`

    Send an access token that Claude Tag gets with a signed JWT (RFC 7523).

    - `type: "oauth2_jwt_bearer"`

    - `audience: string`

      The JWT's `aud` claim.

    - `issuer: string`

      The JWT's `iss` claim.

    - `private_key: string`

      An unencrypted RSA private key in PEM format. Never returned.

    - `token_endpoint: string`

      The HTTPS URL that exchanges the JWT for an access token.

    - `jwt_lifetime_seconds: optional number or null`

      How many seconds each JWT is valid, 1 to 3,600. Defaults to 300.

      format: int32

    - `scope: optional string or null`

      The JWT's `scope` claim. Null sends none.

    - `subject: optional string or null`

      The JWT's `sub` claim. Null sends none.

- `display_name: string`

  A single-line name, up to 255 characters.

- `path_prefixes: optional array of string or null`

  The path prefixes to send the credential to. Up to 8 entries of up to 128 bytes each, each starting with `/`. Null or an empty list allows every path.
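
A multi-line PEM key has to be escaped before it fits in the `private_key` string. The sketch below builds an `oauth2_jwt_bearer` body from a key file. The helpers, display name, issuer, audience, and `example.com` URLs are hypothetical placeholders, and it assumes the key file uses LF line endings.

```bash
# Hypothetical helper: turn each line break on stdin into the two characters \n.
# Assumption: LF line endings, and no quotes or backslashes in the PEM text.
pem_to_json() {
  local line
  while IFS= read -r line || [ -n "$line" ]; do
    printf '%s\\n' "$line"
  done
}

# Hypothetical helper: print a request body that uses the PEM key in file $1.
# Every value other than the field names and "type" is a placeholder.
jwt_bearer_body() {
  local key
  key=$(pem_to_json < "$1")
  cat <<EOF
{
  "display_name": "Example reporting API",
  "allowed_hosts": ["api.example.com"],
  "path_prefixes": ["/api/v1/"],
  "auth": {
    "type": "oauth2_jwt_bearer",
    "audience": "https://auth.example.com/token",
    "issuer": "client@example.com",
    "private_key": "$key",
    "token_endpoint": "https://auth.example.com/token",
    "jwt_lifetime_seconds": 300
  }
}
EOF
}
```

The output contains the private key, so write it only to a file with restricted permissions and delete it after the request.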

#### Returns

- `BetaClaudeTagBundleCredential object`

  A secret a Bundle holds for an outside service. Claude Tag adds it to the requests that a session sends to that service, and does not give it to the session.

  - `type: "bundle_credential"`

  - `id: string`

    The credential's identifier. Starts with `apc_`.

  - `allowed_hosts: array of string`

    The hosts the credential is sent to. An entry is a hostname, or `*.` followed by a domain, which covers the hosts under that domain and not the domain itself. Never empty.

  - `auth: BetaClaudeTagBundleCredentialAuth`

    How the credential authenticates.

    - `BetaClaudeTagBundleCredentialBearerAuth object`

      The credential sends fixed headers.

      - `type: "bearer"`

      - `headers: array of BetaClaudeTagBundleCredentialHeader`

        The headers it sends. Their values are never returned.

        - `name: string`

          The header's name.

    - `BetaClaudeTagBundleCredentialBasicAuth object`

      The credential sends a username and password by HTTP Basic authentication. Neither is returned.

      - `type: "basic"`

    - `BetaClaudeTagBundleCredentialAnthropicOIDCAuth object`

      A credential of the type `anthropic_oidc`, which is managed in claude.ai.

      - `type: "anthropic_oidc"`

    - `BetaClaudeTagBundleCredentialAWSSigV4Auth object`

      A credential of the type `aws_sigv4`, which is managed in claude.ai.

      - `type: "aws_sigv4"`

    - `BetaClaudeTagBundleCredentialBodyParamAuth object`

      A credential of the type `body_param`, which is managed in claude.ai.

      - `type: "body_param"`

    - `BetaClaudeTagBundleCredentialGCPServiceAccountKeyAuth object`

      An access token that Claude Tag gets with a Google Cloud service-account key.

      - `type: "gcp_service_account_key"`

      - `scope: string`

        The scope of its access tokens.

      - `subject: string or null`

        The email address of the Google Workspace user it acts as. Null when it acts as the service account.

    - `BetaClaudeTagBundleCredentialMCPOAuthAuth object`

      A credential of the type `mcp_oauth`, which is managed in claude.ai.

      - `type: "mcp_oauth"`

    - `BetaClaudeTagBundleCredentialOAuth2AuthorizationCodeAuth object`

      A credential of the type `oauth2_authorization_code`, which is managed in claude.ai.

      - `type: "oauth2_authorization_code"`

    - `BetaClaudeTagBundleCredentialOAuth2ClientCredentialsAuth object`

      A credential of the type `oauth2_client_credentials`, which is managed in claude.ai.

      - `type: "oauth2_client_credentials"`

    - `BetaClaudeTagBundleCredentialOAuth2JWTBearerAuth object`

      An access token that Claude Tag gets with a signed JWT (RFC 7523).

      - `type: "oauth2_jwt_bearer"`

      - `audience: string`

        The JWT's `aud` claim.

      - `issuer: string`

        The JWT's `iss` claim.

      - `jwt_lifetime_seconds: number`

        How many seconds each JWT is valid.

        format: int32

      - `scope: string or null`

        The JWT's `scope` claim. Null when it has none.

      - `subject: string or null`

        The JWT's `sub` claim. Null when it has none.

      - `token_endpoint: string`

        The URL that exchanges the JWT for an access token.

    - `BetaClaudeTagBundleCredentialGCPIAPAuth object`

      A credential of the type `gcp_iap`, which is managed in claude.ai.

      - `type: "gcp_iap"`

  - `bundle_id: string`

    The Bundle's identifier. Starts with `capp_`.

  - `created_at: string`

    Time the credential was created.

    format: date-time

  - `display_name: string`

    The credential's name. Always set.

  - `last_used_at: string or null`

    Time the credential was last sent. Null if it has never been sent. The value can lag behind the most recent use.

    format: date-time

  - `path_prefixes: array of string or null`

    The path prefixes the credential is sent to. Empty when every path is allowed. Null when `read_only` is true.

  - `read_only: boolean`

    True when this API cannot update or delete the credential. Change such a credential in claude.ai instead.

  - `updated_at: string`

    Time of the last change to the credential.

    format: date-time
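
The following sketch models how `allowed_hosts` and `path_prefixes` select requests. Both functions are hypothetical. An entry has no port, a `*.` entry covers subdomains at any depth, and a path prefix matches every path that starts with that text.

```bash
# Hypothetical helper: does the host ($1) match any allowed_hosts entry ($2...)?
# Entries have no ports, and "*." covers any subdomain depth.
host_allowed() {
  host=$1
  shift
  for entry in "$@"; do
    case "$entry" in
      \*.*)
        domain=${entry#\*.}
        # Require at least one character before ".domain", which excludes the bare domain.
        case "$host" in ?*."$domain") return 0 ;; esac
        ;;
      *)
        if [ "$host" = "$entry" ]; then return 0; fi
        ;;
    esac
  done
  return 1
}

# Hypothetical helper: does the path ($1) start with any prefix ($2...)?
# Plain string prefix comparison.
path_allowed() {
  req_path=$1
  shift
  # An empty list allows every path.
  if [ "$#" -eq 0 ]; then return 0; fi
  for prefix in "$@"; do
    case "$req_path" in "$prefix"*) return 0 ;; esac
  done
  return 1
}

host_allowed api.example.com '*.example.com' && echo "subdomain matches"
host_allowed example.com '*.example.com' || echo "bare domain does not match"
```

To cover a domain and its subdomains together, list both entries, as in `example.com` and `*.example.com`.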

#### Errors

Any method can also return the general [HTTP errors](https://platform.claude.com/docs/en/api/errors?sdk=http).

Each code below is the value of `error.details.error_code` in the response body.

- `bundle_attachment_not_supported` (HTTP status 400)

  The Bundle has an attachment that this API cannot edit, so the Bundle can be changed only in claude.ai.

- `bundle_on_call` (HTTP status 400)

  This Bundle is managed in claude.ai and can't be changed through the API.

- `cmek_not_ruled_out` (HTTP status 400)

  The request is not supported for an organization that may use customer-managed encryption keys.

- `cmek_operation_unsupported` (HTTP status 400)

  The request is not supported for an organization that uses customer-managed encryption keys.

- `credential_auth_required` (HTTP status 400)

  The update omits the secret, but it lets the credential match a request that it did not match before or changes a setting in `auth`.

- `credential_host_not_allowed` (HTTP status 400)

  The request includes a host that no credential may reach.

- `credential_host_restricted` (HTTP status 400)

  One of the organization's network rules blocks, or requires approval for, requests to a host named in this request.

- `credential_limit_exceeded` (HTTP status 400)

  The Bundle already holds the maximum number of credentials. Only a create request returns this error.

- `api_key_scope_missing` (HTTP status 403)

  The API key lacks the scope the request needs: `read:claude_tag` for a read, `write:claude_tag` for a change.

- `claude_tag_writes_not_enabled` (HTTP status 403)

  Changes through the Claude Tag API are not enabled for the organization.

- `compliance_configuration_restricted` (HTTP status 403)

  The organization's compliance configuration does not let Claude Tag store anything new.

- `organization_level_scoped_api_key_required` (HTTP status 403)

  The request did not authenticate with a scoped API key that is bound at the organization level.

- `remote_sessions_not_enabled` (HTTP status 403)

  Remote sessions are not enabled for the organization.

- `credential_already_exists` (HTTP status 409)

  Another credential of the Bundle has the same `allowed_hosts` and `path_prefixes`.

- `credential_host_in_use` (HTTP status 409)

  `allowed_hosts` covers a host that a read-only credential of the Bundle also covers.
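
A script can branch on `error.details.error_code` rather than on the HTTP status alone, since several codes share one status. In this sketch, `error_code` and `next_step` are hypothetical helpers, the suggested steps are one reading of the descriptions above, and the sample body is trimmed to the single documented field.

```bash
# Hypothetical helper: print the error_code value from a JSON body on stdin.
# Assumption: the key and its value are on the same line.
error_code() {
  sed -n 's/.*"error_code"[[:space:]]*:[[:space:]]*"\([^"]*\)".*/\1/p' | head -n 1
}

# Hypothetical helper: map a code to a suggested (assumed) next step.
next_step() {
  case "$1" in
    bundle_attachment_not_supported|bundle_on_call)
      echo "edit the Bundle in claude.ai" ;;
    credential_host_not_allowed|credential_host_restricted|credential_host_in_use)
      echo "review allowed_hosts" ;;
    credential_already_exists)
      echo "update the existing credential instead" ;;
    credential_limit_exceeded)
      echo "delete an unused credential first" ;;
    api_key_scope_missing|organization_level_scoped_api_key_required)
      echo "use an organization-level key with write:claude_tag" ;;
    "")
      echo "no error code: check the HTTP status" ;;
    *)
      echo "unhandled code: $1" ;;
  esac
}

# Illustrative body, trimmed to the documented field.
body='{"error":{"details":{"error_code":"credential_limit_exceeded"}}}'
next_step "$(printf '%s\n' "$body" | error_code)"  # prints "delete an unused credential first"
```

The `sed` extraction avoids extra dependencies. Where `jq` is available, `jq -r '.error.details.error_code'` is a sturdier way to read the field.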

#### Example

```bash
curl https://api.anthropic.com/v1/organizations/claude_tag/bundles/$BUNDLE_ID/credentials \
    -H 'Content-Type: application/json' \
    -H 'anthropic-version: 2026-10-21' \
    -H 'anthropic-beta: experimental-claude-tag-2026-10-21' \
    -H "Authorization: Bearer $ANTHROPIC_API_KEY" \
    -d '{
          "allowed_hosts": [
            "api.example.com"
          ],
          "auth": {
            "headers": [
              {
                "name": "Authorization",
                "value": "Bearer YOUR_TOKEN"
              }
            ],
            "type": "bearer"
          },
          "display_name": "Internal billing API",
          "path_prefixes": [
            "/api/v1/"
          ]
        }'
```

##### Response (200)

```json
{
  "id": "apc_01SvpyRQK3nN6eH9uhRA7n1q",
  "allowed_hosts": [
    "api.example.com"
  ],
  "auth": {
    "headers": [
      {
        "name": "Authorization"
      }
    ],
    "type": "bearer"
  },
  "bundle_id": "capp_011CZkZjLP1cWxj5EtMmdgbq",
  "created_at": "2026-12-09T18:00:00Z",
  "display_name": "Internal billing API",
  "last_used_at": null,
  "path_prefixes": [
    "/api/v1/"
  ],
  "read_only": false,
  "type": "bundle_credential",
  "updated_at": "2026-12-09T18:00:00Z"
}
```
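
An `oauth2_jwt_bearer` credential needs a multi-line PEM key inside a JSON string. This sketch shows one way to build that body. The function name, host, issuer, audience, scope, and token URL are placeholders, and it assumes the create request uses the same `auth` field names as the update request.

```bash
# Hypothetical helper: create an oauth2_jwt_bearer credential from a PEM file ($1).
# Assumptions: Unix line endings in the key file, placeholder values in the body,
# and the same auth field names as the update request.
create_jwt_credential() {
  # End each PEM line with a literal \n so that the key fits in one JSON string.
  key=$(awk '{ printf "%s\\n", $0 }' "$1")
  curl "https://api.anthropic.com/v1/organizations/claude_tag/bundles/$BUNDLE_ID/credentials" \
      -H 'Content-Type: application/json' \
      -H 'anthropic-version: 2026-10-21' \
      -H 'anthropic-beta: experimental-claude-tag-2026-10-21' \
      -H "Authorization: Bearer $ANTHROPIC_API_KEY" \
      --data-binary @- <<EOF
{
  "allowed_hosts": ["api.example.com"],
  "auth": {
    "type": "oauth2_jwt_bearer",
    "audience": "https://auth.example.com",
    "issuer": "billing-client",
    "private_key": "$key",
    "token_endpoint": "https://auth.example.com/token",
    "jwt_lifetime_seconds": 300,
    "scope": "invoices.read"
  },
  "display_name": "Internal billing API"
}
EOF
}
```

Call it as `create_jwt_credential key.pem`. Passing the body on standard input keeps the private key out of curl's command-line arguments.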

### Get Bundle Credential

**GET** `/v1/organizations/claude_tag/bundles/{bundle_id}/credentials/{credential_id}`

Get one credential of a Bundle. No secret is returned.

#### Path parameters

- `bundle_id: string`

  The Bundle's identifier, starting with `capp_`.

- `credential_id: string`

  The credential's identifier, starting with `apc_`.

#### Headers

- `"anthropic-version": optional string`

  The version of the Claude API you want to use.

  Read more about versioning and our version history [here](https://platform.claude.com/docs/en/api/versioning?sdk=http).

- `"anthropic-beta": optional array of AnthropicBeta`

  This endpoint is in beta: requests must send `experimental-claude-tag-2026-10-21` in this header.

  - `string`

  - `"computer-use-2024-10-22"`

  - `"computer-use-2025-01-24"`

  - `"output-128k-2025-02-19"`

  - `"mcp-client-2025-04-04"`

  - `"mcp-client-2025-11-20"`

  - `"dev-full-thinking-2025-05-14"`

  - `"interleaved-thinking-2025-05-14"`

  - `"code-execution-2025-05-22"`

  - `"context-1m-2025-08-07"`

  - `"context-management-2025-06-27"`

  - `"model-context-window-exceeded-2025-08-26"`

  - `"fast-mode-2026-02-01"`

  - `"output-300k-2026-03-24"`

  - `"user-profiles-2026-03-24"`

  - `"user-profiles-2026-08-18"`

  - `"user-profiles-2026-09-04"`

  - `"advisor-tool-2026-03-01"`

  - `"managed-agents-2026-04-01"`

  - `"dreaming-2026-04-21"`

  - `"thinking-token-count-2026-05-13"`

  - `"server-side-fallback-2026-06-01"`

  - `"server-side-fallback-2026-07-01"`

  - `"fallback-credit-2026-06-01"`

  - `"fallback-credit-2026-07-01"`

  - `"agent-memory-2026-07-22"`

  - `"mid-conversation-tool-changes-2026-07-01"`

  - `"compact-2026-01-12"`

  - `"computer-use-2025-11-24"`

  - `"mcp-tunnels-2026-06-22"`

  - `"structured-outputs-2025-11-13"`

  - `"task-budgets-2026-03-13"`

  - `"thinking-display-updates-2026-08-18"`

  - `"mid-conversation-output-config-2026-07-01"`

  - `"thinking-binding-controls-2026-08-01"`

  - `"mid-conversation-system-clear-at-2026-08-21"`

  - `"compact-2026-09-04"`

  - `"inline-tools-2026-09-15"`

  - `"mcp-client-2026-09-15"`

  - `"ce-plugins-2026-09-01"`

  - `"spend-limit-reads-2026-09-26"`

  - `"telemetry-destinations-2026-08-11"`

  - `"webhooks-2026-10-07"`

  - `"admin-user-sign-out-2026-10-08"`

  - `"message-threads-2026-08-12"`

  - `"analytics-usage-cost-2026-08-24"`

  - `"experimental-claude-tag-2026-10-21"`

  - `"admin-ip-allowlist-2026-10-22"`

  - `"ce-claude-code-managed-settings-2026-10-06"`

  - `"ce-connectors-2026-09-16"`

  - `"ce-project-tags-2026-10-09"`

  - `"efs-2026-10-01"`

  - `"google-managed-data-controls-2026-09-01"`

  - `"mcp-client-2026-11-21"`

  - `"platform-efs-attestation-2026-11-05"`

  - `"resumption-2026-10-08"`

  - `"thinking-display-titles-2026-12-01"`

  - `"user-profiles-billing-2026-10-01"`

#### Returns

- `BetaClaudeTagBundleCredential object`

  A secret that a Bundle holds for an outside service. Claude Tag adds it to the requests that a session sends to that service but does not give it to the session.

  - `type: "bundle_credential"`

  - `id: string`

    The credential's identifier. Starts with `apc_`.

  - `allowed_hosts: array of string`

    The hosts the credential is sent to. Each entry is either a hostname or `*.` followed by a domain. A `*.` entry covers the hosts under that domain but not the domain itself. Never empty.

  - `auth: BetaClaudeTagBundleCredentialAuth`

    How the credential authenticates.

    - `BetaClaudeTagBundleCredentialBearerAuth object`

      The credential sends fixed headers.

      - `type: "bearer"`

      - `headers: array of BetaClaudeTagBundleCredentialHeader`

        The headers it sends. Their values are never returned.

        - `name: string`

          The header's name.

    - `BetaClaudeTagBundleCredentialBasicAuth object`

      The credential sends a username and password by HTTP Basic authentication. Neither is returned.

      - `type: "basic"`

    - `BetaClaudeTagBundleCredentialAnthropicOIDCAuth object`

      A credential of the type `anthropic_oidc`, which is managed in claude.ai.

      - `type: "anthropic_oidc"`

    - `BetaClaudeTagBundleCredentialAWSSigV4Auth object`

      A credential of the type `aws_sigv4`, which is managed in claude.ai.

      - `type: "aws_sigv4"`

    - `BetaClaudeTagBundleCredentialBodyParamAuth object`

      A credential of the type `body_param`, which is managed in claude.ai.

      - `type: "body_param"`

    - `BetaClaudeTagBundleCredentialGCPServiceAccountKeyAuth object`

      An access token that Claude Tag gets with a Google Cloud service-account key.

      - `type: "gcp_service_account_key"`

      - `scope: string`

        The scope of its access tokens.

      - `subject: string or null`

        The email address of the Google Workspace user it acts as. Null when it acts as the service account.

    - `BetaClaudeTagBundleCredentialMCPOAuthAuth object`

      A credential of the type `mcp_oauth`, which is managed in claude.ai.

      - `type: "mcp_oauth"`

    - `BetaClaudeTagBundleCredentialOAuth2AuthorizationCodeAuth object`

      A credential of the type `oauth2_authorization_code`, which is managed in claude.ai.

      - `type: "oauth2_authorization_code"`

    - `BetaClaudeTagBundleCredentialOAuth2ClientCredentialsAuth object`

      A credential of the type `oauth2_client_credentials`, which is managed in claude.ai.

      - `type: "oauth2_client_credentials"`

    - `BetaClaudeTagBundleCredentialOAuth2JWTBearerAuth object`

      An access token that Claude Tag gets with a signed JWT (RFC 7523).

      - `type: "oauth2_jwt_bearer"`

      - `audience: string`

        The JWT's `aud` claim.

      - `issuer: string`

        The JWT's `iss` claim.

      - `jwt_lifetime_seconds: number`

        How many seconds each JWT is valid.

        format: int32

      - `scope: string or null`

        The JWT's `scope` claim. Null when it has none.

      - `subject: string or null`

        The JWT's `sub` claim. Null when it has none.

      - `token_endpoint: string`

        The URL that exchanges the JWT for an access token.

    - `BetaClaudeTagBundleCredentialGCPIAPAuth object`

      A credential of the type `gcp_iap`, which is managed in claude.ai.

      - `type: "gcp_iap"`

  - `bundle_id: string`

    The Bundle's identifier. Starts with `capp_`.

  - `created_at: string`

    Time the credential was created.

    format: date-time

  - `display_name: string`

    The credential's name. Always set.

  - `last_used_at: string or null`

    Time the credential was last sent. Null if it has never been sent. The value can lag behind the most recent use.

    format: date-time

  - `path_prefixes: array of string or null`

    The path prefixes the credential is sent to. Empty when every path is allowed. Null when `read_only` is true.

  - `read_only: boolean`

    True when this API cannot update or delete the credential. Change such a credential in claude.ai instead.

  - `updated_at: string`

    Time of the last change to the credential.

    format: date-time

#### Errors

Any method can also return the general [HTTP errors](https://platform.claude.com/docs/en/api/errors?sdk=http).

Each code below is the value of `error.details.error_code` in the response body.

- `api_key_scope_missing` (HTTP status 403)

  The API key lacks the scope the request needs: `read:claude_tag` for a read, `write:claude_tag` for a change.

- `claude_tag_writes_not_enabled` (HTTP status 403)

  Changes through the Claude Tag API are not enabled for the organization.

- `compliance_configuration_restricted` (HTTP status 403)

  The organization's compliance configuration does not let Claude Tag store anything new.

- `organization_level_scoped_api_key_required` (HTTP status 403)

  The request did not authenticate with a scoped API key that is bound at the organization level.

#### Example

```bash
curl https://api.anthropic.com/v1/organizations/claude_tag/bundles/$BUNDLE_ID/credentials/$CREDENTIAL_ID \
    -H 'anthropic-version: 2026-10-21' \
    -H 'anthropic-beta: experimental-claude-tag-2026-10-21' \
    -H "Authorization: Bearer $ANTHROPIC_API_KEY"
```

##### Response (200)

```json
{
  "id": "apc_01SvpyRQK3nN6eH9uhRA7n1q",
  "allowed_hosts": [
    "api.example.com"
  ],
  "auth": {
    "headers": [
      {
        "name": "Authorization"
      }
    ],
    "type": "bearer"
  },
  "bundle_id": "capp_011CZkZjLP1cWxj5EtMmdgbq",
  "created_at": "2026-12-09T18:00:00Z",
  "display_name": "Internal billing API",
  "last_used_at": null,
  "path_prefixes": [
    "/api/v1/"
  ],
  "read_only": false,
  "type": "bundle_credential",
  "updated_at": "2026-12-09T18:00:00Z"
}
```
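
One use of this endpoint is to read `read_only` before attempting an update or a delete. A minimal sketch, where `credential_is_editable` is a hypothetical helper that assumes the key and its value appear on the same line of the response:

```bash
# Hypothetical helper: succeed only when the credential reports "read_only": false.
# Assumption: the key and its value are on the same line of the response.
credential_is_editable() {
  # With --fail, an HTTP error prints no body, so grep finds no match and the check fails.
  curl -sS --fail "https://api.anthropic.com/v1/organizations/claude_tag/bundles/$BUNDLE_ID/credentials/$CREDENTIAL_ID" \
      -H 'anthropic-version: 2026-10-21' \
      -H 'anthropic-beta: experimental-claude-tag-2026-10-21' \
      -H "Authorization: Bearer $ANTHROPIC_API_KEY" \
    | grep -Eq '"read_only"[[:space:]]*:[[:space:]]*false'
}
```

Use it as a guard, for example `credential_is_editable || echo "change it in claude.ai"`. A failed request is treated the same as a read-only credential, which errs on the side of making no change.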

### Update Bundle Credential

**POST** `/v1/organizations/claude_tag/bundles/{bundle_id}/credentials/{credential_id}`

Change a credential of a Bundle. The credential keeps its identifier, and a field left out is unchanged. The update is all or nothing: if any field is refused, no field is stored. You must include the secret if the update changes a setting in `auth` or lets the credential match requests that it did not match before. A credential whose `read_only` is true can be changed only in claude.ai.
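
For `path_prefixes`, an update matches new requests when some new prefix does not start with any current prefix. The sketch below applies that reading to predict whether the secret is needed. `widens_paths` is a hypothetical helper, it assumes plain string prefixes without spaces or glob characters, and it ignores changes to `allowed_hosts` and `auth`.

```bash
# Hypothetical helper: succeed when the new prefixes ($2) match paths that the
# current prefixes ($1) do not. Both lists are space-separated.
# Assumption: plain string prefixes with no spaces or glob characters.
widens_paths() {
  old=$1
  new=$2
  # Every path is already allowed, so nothing can be wider.
  if [ -z "$old" ]; then return 1; fi
  # An empty new list allows every path.
  if [ -z "$new" ]; then return 0; fi
  for n in $new; do
    covered=no
    for o in $old; do
      case "$n" in "$o"*) covered=yes ;; esac
    done
    if [ "$covered" = no ]; then return 0; fi
  done
  return 1
}

widens_paths "/api/v1/" "/api/" && echo "wider: include the secret"
widens_paths "/api/" "/api/v1/" || echo "narrower: no new paths match"
```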

#### Path parameters

- `bundle_id: string`

  The Bundle's identifier, starting with `capp_`.

- `credential_id: string`

  The credential's identifier, starting with `apc_`.

#### Headers

- `"anthropic-version": optional string`

  The version of the Claude API you want to use.

  Read more about versioning and our version history [here](https://platform.claude.com/docs/en/api/versioning?sdk=http).

- `"anthropic-beta": optional array of AnthropicBeta`

  This endpoint is in beta: requests must send `experimental-claude-tag-2026-10-21` in this header.

  - `string`

  - `"computer-use-2024-10-22"`

  - `"computer-use-2025-01-24"`

  - `"output-128k-2025-02-19"`

  - `"mcp-client-2025-04-04"`

  - `"mcp-client-2025-11-20"`

  - `"dev-full-thinking-2025-05-14"`

  - `"interleaved-thinking-2025-05-14"`

  - `"code-execution-2025-05-22"`

  - `"context-1m-2025-08-07"`

  - `"context-management-2025-06-27"`

  - `"model-context-window-exceeded-2025-08-26"`

  - `"fast-mode-2026-02-01"`

  - `"output-300k-2026-03-24"`

  - `"user-profiles-2026-03-24"`

  - `"user-profiles-2026-08-18"`

  - `"user-profiles-2026-09-04"`

  - `"advisor-tool-2026-03-01"`

  - `"managed-agents-2026-04-01"`

  - `"dreaming-2026-04-21"`

  - `"thinking-token-count-2026-05-13"`

  - `"server-side-fallback-2026-06-01"`

  - `"server-side-fallback-2026-07-01"`

  - `"fallback-credit-2026-06-01"`

  - `"fallback-credit-2026-07-01"`

  - `"agent-memory-2026-07-22"`

  - `"mid-conversation-tool-changes-2026-07-01"`

  - `"compact-2026-01-12"`

  - `"computer-use-2025-11-24"`

  - `"mcp-tunnels-2026-06-22"`

  - `"structured-outputs-2025-11-13"`

  - `"task-budgets-2026-03-13"`

  - `"thinking-display-updates-2026-08-18"`

  - `"mid-conversation-output-config-2026-07-01"`

  - `"thinking-binding-controls-2026-08-01"`

  - `"mid-conversation-system-clear-at-2026-08-21"`

  - `"compact-2026-09-04"`

  - `"inline-tools-2026-09-15"`

  - `"mcp-client-2026-09-15"`

  - `"ce-plugins-2026-09-01"`

  - `"spend-limit-reads-2026-09-26"`

  - `"telemetry-destinations-2026-08-11"`

  - `"webhooks-2026-10-07"`

  - `"admin-user-sign-out-2026-10-08"`

  - `"message-threads-2026-08-12"`

  - `"analytics-usage-cost-2026-08-24"`

  - `"experimental-claude-tag-2026-10-21"`

  - `"admin-ip-allowlist-2026-10-22"`

  - `"ce-claude-code-managed-settings-2026-10-06"`

  - `"ce-connectors-2026-09-16"`

  - `"ce-project-tags-2026-10-09"`

  - `"efs-2026-10-01"`

  - `"google-managed-data-controls-2026-09-01"`

  - `"mcp-client-2026-11-21"`

  - `"platform-efs-attestation-2026-11-05"`

  - `"resumption-2026-10-08"`

  - `"thinking-display-titles-2026-12-01"`

  - `"user-profiles-billing-2026-10-01"`

#### Body parameters

- `allowed_hosts: optional array of string`

  The hosts to send the credential to. Send the whole list, which replaces the current one. 1 to 100 entries. Each entry is either a hostname or `*.` followed by a domain.

- `auth: optional BetaClaudeTagBundleCredentialAuthUpdate`

  How the credential authenticates. Its `type` must match the credential's. For `bearer` and `basic`, it replaces the whole object. For `gcp_service_account_key` and `oauth2_jwt_bearer`, a field left out is unchanged.

  - `BetaClaudeTagBundleCredentialBearerAuthParam object`

    Send fixed headers. Each replaces a header of the same name that the session sent.

    - `type: "bearer"`

    - `headers: array of BetaClaudeTagBundleCredentialHeaderParam`

      The headers to send, 1 to 16.

      - `name: string`

        An HTTP header name, up to 128 bytes.

      - `value: string`

        The header's whole value, with any scheme, as in `Bearer sk_...`. Up to 8,192 bytes. Never returned.

  - `BetaClaudeTagBundleCredentialBasicAuthParam object`

    Send a username and password by HTTP Basic authentication.

    - `type: "basic"`

    - `password: string`

      The password, up to 8,192 bytes. It can be empty. Never returned.

    - `username: string`

      The username, 1 to 512 bytes. Never returned.

  - `BetaClaudeTagBundleCredentialGCPServiceAccountKeyAuthUpdate object`

    Send an access token that Claude Tag gets with a Google Cloud service-account key. A field left out is unchanged.

    - `type: "gcp_service_account_key"`

    - `key: optional string`

      The JSON key file of a Google Cloud service account. Required when the update changes another field of `auth` or lets the credential match requests that it did not match before. Never returned.

    - `scope: optional string`

      One or more OAuth scopes, separated by spaces.

    - `subject: optional string or null`

      The email address of the Google Workspace user to act as. Set it to null to act as the service account.

  - `BetaClaudeTagBundleCredentialOAuth2JWTBearerAuthUpdate object`

    Send an access token that Claude Tag gets with a signed JWT (RFC 7523). A field left out is unchanged.

    - `type: "oauth2_jwt_bearer"`

    - `audience: optional string`

      The JWT's `aud` claim.

    - `issuer: optional string`

      The JWT's `iss` claim.

    - `jwt_lifetime_seconds: optional number or null`

      How many seconds each JWT is valid, 1 to 3,600. Null resets it to 300.

      format: int32

    - `private_key: optional string`

      An unencrypted RSA private key in PEM format. Required when the update changes another field of `auth` or lets the credential match requests that it did not match before. A new key sent alone keeps the current `token_endpoint`, so check that URL first. Never returned.

    - `scope: optional string or null`

      The JWT's `scope` claim. Null omits the claim.

    - `subject: optional string or null`

      The JWT's `sub` claim. Null omits the claim.

    - `token_endpoint: optional string`

      The HTTPS URL that exchanges the JWT for an access token.

- `display_name: optional string`

  A single-line name, up to 255 characters.

- `path_prefixes: optional array of string or null`

  The path prefixes to send the credential to. Send the whole list, which replaces the current one. Up to 8 entries of up to 128 bytes each, and each must start with `/`. Null or an empty list allows every path.
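
Because a new `private_key` sent alone keeps the current `token_endpoint`, a rotation script can confirm that URL first. This is a sketch: `rotate_jwt_key` is a hypothetical helper, and it assumes a key file with Unix line endings and a response in which the URL has no escaped characters.

```bash
# Hypothetical helper: replace the private key with the PEM file ($1), but only
# when the stored token_endpoint equals the expected URL ($2).
# Assumptions: Unix line endings, no escaped characters in the returned URL.
rotate_jwt_key() {
  url="https://api.anthropic.com/v1/organizations/claude_tag/bundles/$BUNDLE_ID/credentials/$CREDENTIAL_ID"

  # Read the endpoint that the new key would be used with.
  current=$(curl -sS --fail "$url" \
      -H 'anthropic-version: 2026-10-21' \
      -H 'anthropic-beta: experimental-claude-tag-2026-10-21' \
      -H "Authorization: Bearer $ANTHROPIC_API_KEY" \
    | sed -n 's/.*"token_endpoint"[[:space:]]*:[[:space:]]*"\([^"]*\)".*/\1/p')
  if [ "$current" != "$2" ]; then
    echo "unexpected token_endpoint: $current" >&2
    return 1
  fi

  # End each PEM line with a literal \n so that the key fits in one JSON string.
  key=$(awk '{ printf "%s\\n", $0 }' "$1")
  # Only type and private_key are sent, so the other auth fields are unchanged.
  curl -sS --fail "$url" \
      -H 'Content-Type: application/json' \
      -H 'anthropic-version: 2026-10-21' \
      -H 'anthropic-beta: experimental-claude-tag-2026-10-21' \
      -H "Authorization: Bearer $ANTHROPIC_API_KEY" \
      --data-binary @- <<EOF
{"auth": {"type": "oauth2_jwt_bearer", "private_key": "$key"}}
EOF
}
```

Call it as `rotate_jwt_key new-key.pem https://auth.example.com/token`, where both arguments are placeholders.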

#### Returns

- `BetaClaudeTagBundleCredential object`

  A secret that a Bundle holds for an outside service. Claude Tag adds it to the requests that a session sends to that service but does not give it to the session.

  - `type: "bundle_credential"`

  - `id: string`

    The credential's identifier. Starts with `apc_`.

  - `allowed_hosts: array of string`

    The hosts the credential is sent to. Each entry is either a hostname or `*.` followed by a domain. A `*.` entry covers the hosts under that domain but not the domain itself. Never empty.

  - `auth: BetaClaudeTagBundleCredentialAuth`

    How the credential authenticates.

    - `BetaClaudeTagBundleCredentialBearerAuth object`

      The credential sends fixed headers.

      - `type: "bearer"`

      - `headers: array of BetaClaudeTagBundleCredentialHeader`

        The headers it sends. Their values are never returned.

        - `name: string`

          The header's name.

    - `BetaClaudeTagBundleCredentialBasicAuth object`

      The credential sends a username and password by HTTP Basic authentication. Neither is returned.

      - `type: "basic"`

    - `BetaClaudeTagBundleCredentialAnthropicOIDCAuth object`

      A credential of the type `anthropic_oidc`, which is managed in claude.ai.

      - `type: "anthropic_oidc"`

    - `BetaClaudeTagBundleCredentialAWSSigV4Auth object`

      A credential of the type `aws_sigv4`, which is managed in claude.ai.

      - `type: "aws_sigv4"`

    - `BetaClaudeTagBundleCredentialBodyParamAuth object`

      A credential of the type `body_param`, which is managed in claude.ai.

      - `type: "body_param"`

    - `BetaClaudeTagBundleCredentialGCPServiceAccountKeyAuth object`

      An access token that Claude Tag gets with a Google Cloud service-account key.

      - `type: "gcp_service_account_key"`

      - `scope: string`

        The scope of its access tokens.

      - `subject: string or null`

        The email address of the Google Workspace user it acts as. Null when it acts as the service account.

    - `BetaClaudeTagBundleCredentialMCPOAuthAuth object`

      A credential of the type `mcp_oauth`, which is managed in claude.ai.

      - `type: "mcp_oauth"`

    - `BetaClaudeTagBundleCredentialOAuth2AuthorizationCodeAuth object`

      A credential of the type `oauth2_authorization_code`, which is managed in claude.ai.

      - `type: "oauth2_authorization_code"`

    - `BetaClaudeTagBundleCredentialOAuth2ClientCredentialsAuth object`

      A credential of the type `oauth2_client_credentials`, which is managed in claude.ai.

      - `type: "oauth2_client_credentials"`

    - `BetaClaudeTagBundleCredentialOAuth2JWTBearerAuth object`

      An access token that Claude Tag gets with a signed JWT (RFC 7523).

      - `type: "oauth2_jwt_bearer"`

      - `audience: string`

        The JWT's `aud` claim.

      - `issuer: string`

        The JWT's `iss` claim.

      - `jwt_lifetime_seconds: number`

        How many seconds each JWT is valid.

        format: int32

      - `scope: string or null`

        The JWT's `scope` claim. Null when it has none.

      - `subject: string or null`

        The JWT's `sub` claim. Null when it has none.

      - `token_endpoint: string`

        The URL that exchanges the JWT for an access token.

    - `BetaClaudeTagBundleCredentialGCPIAPAuth object`

      A credential of the type `gcp_iap`, which is managed in claude.ai.

      - `type: "gcp_iap"`

  - `bundle_id: string`

    The Bundle's identifier. Starts with `capp_`.

  - `created_at: string`

    Time the credential was created.

    format: date-time

  - `display_name: string`

    The credential's name. Always set.

  - `last_used_at: string or null`

    Time the credential was last sent. Null if it has never been sent. The value can lag behind the most recent use.

    format: date-time

  - `path_prefixes: array of string or null`

    The path prefixes the credential is sent to. Empty when every path is allowed. Null when `read_only` is true.

  - `read_only: boolean`

    True when this API cannot update or delete the credential. Change such a credential in claude.ai instead.

  - `updated_at: string`

    Time of the last change to the credential.

    format: date-time

#### Errors

Any method can also return the general [HTTP errors](https://platform.claude.com/docs/en/api/errors?sdk=http).

Each code below is the value of `error.details.error_code` in the response body.

- `bundle_attachment_not_supported` (HTTP status 400)

  The Bundle has an attachment that this API cannot edit, so the Bundle can be changed only in claude.ai.

- `bundle_on_call` (HTTP status 400)

  This Bundle is managed in claude.ai and can't be changed through the API.

- `cmek_not_ruled_out` (HTTP status 400)

  The request is not supported for an organization that may use customer-managed encryption keys.

- `cmek_operation_unsupported` (HTTP status 400)

  The request is not supported for an organization that uses customer-managed encryption keys.

- `credential_auth_required` (HTTP status 400)

  The update omits the secret, but it lets the credential match a request that it did not match before or changes a setting in `auth`.

- `credential_host_not_allowed` (HTTP status 400)

  The request includes a host that no credential may reach.

- `credential_host_restricted` (HTTP status 400)

  One of the organization's network rules blocks, or requires approval for, requests to a host named in this request.

- `credential_limit_exceeded` (HTTP status 400)

  The Bundle already holds the maximum number of credentials. Only a create request returns this error.

- `credential_read_only` (HTTP status 400)

  The credential is read-only and can be changed only in claude.ai.

- `api_key_scope_missing` (HTTP status 403)

  The API key lacks the scope the request needs: `read:claude_tag` for a read, `write:claude_tag` for a change.

- `claude_tag_writes_not_enabled` (HTTP status 403)

  Changes through the Claude Tag API are not enabled for the organization.

- `compliance_configuration_restricted` (HTTP status 403)

  The organization's compliance configuration does not let Claude Tag store anything new.

- `organization_level_scoped_api_key_required` (HTTP status 403)

  The request did not authenticate with a scoped API key that is bound at the organization level.

- `remote_sessions_not_enabled` (HTTP status 403)

  Remote sessions are not enabled for the organization.

- `credential_already_exists` (HTTP status 409)

  Another credential of the Bundle has the same `allowed_hosts` and `path_prefixes`.

- `credential_host_in_use` (HTTP status 409)

  `allowed_hosts` covers a host that a read-only credential of the Bundle also covers.

- `slack_channel_set_up_settings_conflict` (HTTP status 409)

  The request set up the channel, but something else then changed or removed it. No part of `settings` was stored.

#### Example

```bash
curl https://api.anthropic.com/v1/organizations/claude_tag/bundles/$BUNDLE_ID/credentials/$CREDENTIAL_ID \
    -H 'Content-Type: application/json' \
    -H 'anthropic-version: 2026-10-21' \
    -H 'anthropic-beta: experimental-claude-tag-2026-10-21' \
    -H "Authorization: Bearer $ANTHROPIC_API_KEY" \
    -d '{
          "display_name": "Internal billing API"
        }'
```

##### Response (200)

```json
{
  "id": "apc_01SvpyRQK3nN6eH9uhRA7n1q",
  "allowed_hosts": [
    "api.example.com"
  ],
  "auth": {
    "headers": [
      {
        "name": "Authorization"
      }
    ],
    "type": "bearer"
  },
  "bundle_id": "capp_011CZkZjLP1cWxj5EtMmdgbq",
  "created_at": "2026-12-09T18:00:00Z",
  "display_name": "Internal billing API",
  "last_used_at": null,
  "path_prefixes": [
    "/api/v1/"
  ],
  "read_only": false,
  "type": "bundle_credential",
  "updated_at": "2026-12-09T18:00:00Z"
}
```
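
Renaming a credential needs no secret, but adding a host does. The sketch below sends the whole `allowed_hosts` list together with the full `bearer` object. `add_reports_host` and `reports.example.com` are hypothetical, and the token is assumed to contain no quotes or backslashes.

```bash
# Hypothetical helper: add a second host to a bearer credential, given its token ($1).
# Assumptions: placeholder hosts, and a token with no quotes or backslashes.
add_reports_host() {
  # allowed_hosts is sent as the whole list, so the existing host is repeated.
  # auth is included because the credential now matches requests to a new host.
  curl -sS "https://api.anthropic.com/v1/organizations/claude_tag/bundles/$BUNDLE_ID/credentials/$CREDENTIAL_ID" \
      -H 'Content-Type: application/json' \
      -H 'anthropic-version: 2026-10-21' \
      -H 'anthropic-beta: experimental-claude-tag-2026-10-21' \
      -H "Authorization: Bearer $ANTHROPIC_API_KEY" \
      --data-binary @- <<EOF
{
  "allowed_hosts": ["api.example.com", "reports.example.com"],
  "auth": {
    "type": "bearer",
    "headers": [{"name": "Authorization", "value": "Bearer $1"}]
  }
}
EOF
}
```

Without `auth`, this update would be expected to fail with `credential_auth_required`. For `bearer`, `auth` replaces the whole object, so resend every header the credential should keep.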

### Delete Bundle Credential

**DELETE** `/v1/organizations/claude_tag/bundles/{bundle_id}/credentials/{credential_id}`

Delete a credential and remove the host access it granted. Claude Tag stops sending it within about a minute. Deleting a credential does not revoke the secret at the service. You cannot undo a deletion.
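
Retiring a secret therefore takes two steps: delete the credential here, then revoke the secret at the service. In this sketch, `retire_credential` is a hypothetical helper, the 90-second wait is an assumed margin over "about a minute", and the revoke command depends on the service, so the caller supplies it.

```bash
# Hypothetical helper: delete the credential, wait, then run the caller's revoke command.
retire_credential() {
  # Stop if the delete fails, so that a secret still in use is not revoked.
  curl -sS --fail -X DELETE \
      "https://api.anthropic.com/v1/organizations/claude_tag/bundles/$BUNDLE_ID/credentials/$CREDENTIAL_ID" \
      -H 'anthropic-version: 2026-10-21' \
      -H 'anthropic-beta: experimental-claude-tag-2026-10-21' \
      -H "Authorization: Bearer $ANTHROPIC_API_KEY" || return 1
  # Assumption: 90 seconds is long enough for Claude Tag to stop sending it.
  sleep 90
  # Run the service-specific revoke command passed as arguments.
  "$@"
}
```

Call it as `retire_credential ./revoke-token.sh`, where the script is a placeholder. If the secret has leaked, revoke it at the service first instead of waiting.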

#### Path parameters

- `bundle_id: string`

  The Bundle's identifier, starting with `capp_`.

- `credential_id: string`

  The credential's identifier, starting with `apc_`.

#### Headers

- `"anthropic-version": optional string`

  The version of the Claude API you want to use.

  Read more about versioning and our version history [here](https://platform.claude.com/docs/en/api/versioning?sdk=http).

- `"anthropic-beta": optional array of AnthropicBeta`

  This endpoint is in beta: requests must send `experimental-claude-tag-2026-10-21` in this header.

  - `string`

  - `"computer-use-2024-10-22"`

  - `"computer-use-2025-01-24"`

  - `"output-128k-2025-02-19"`

  - `"mcp-client-2025-04-04"`

  - `"mcp-client-2025-11-20"`

  - `"dev-full-thinking-2025-05-14"`

  - `"interleaved-thinking-2025-05-14"`

  - `"code-execution-2025-05-22"`

  - `"context-1m-2025-08-07"`

  - `"context-management-2025-06-27"`

  - `"model-context-window-exceeded-2025-08-26"`

  - `"fast-mode-2026-02-01"`

  - `"output-300k-2026-03-24"`

  - `"user-profiles-2026-03-24"`

  - `"user-profiles-2026-08-18"`

  - `"user-profiles-2026-09-04"`

  - `"advisor-tool-2026-03-01"`

  - `"managed-agents-2026-04-01"`

  - `"dreaming-2026-04-21"`

  - `"thinking-token-count-2026-05-13"`

  - `"server-side-fallback-2026-06-01"`

  - `"server-side-fallback-2026-07-01"`

  - `"fallback-credit-2026-06-01"`

  - `"fallback-credit-2026-07-01"`

  - `"agent-memory-2026-07-22"`

  - `"mid-conversation-tool-changes-2026-07-01"`

  - `"compact-2026-01-12"`

  - `"computer-use-2025-11-24"`

  - `"mcp-tunnels-2026-06-22"`

  - `"structured-outputs-2025-11-13"`

  - `"task-budgets-2026-03-13"`

  - `"thinking-display-updates-2026-08-18"`

  - `"mid-conversation-output-config-2026-07-01"`

  - `"thinking-binding-controls-2026-08-01"`

  - `"mid-conversation-system-clear-at-2026-08-21"`

  - `"compact-2026-09-04"`

  - `"inline-tools-2026-09-15"`

  - `"mcp-client-2026-09-15"`

  - `"ce-plugins-2026-09-01"`

  - `"spend-limit-reads-2026-09-26"`

  - `"telemetry-destinations-2026-08-11"`

  - `"webhooks-2026-10-07"`

  - `"admin-user-sign-out-2026-10-08"`

  - `"message-threads-2026-08-12"`

  - `"analytics-usage-cost-2026-08-24"`

  - `"experimental-claude-tag-2026-10-21"`

  - `"admin-ip-allowlist-2026-10-22"`

  - `"ce-claude-code-managed-settings-2026-10-06"`

  - `"ce-connectors-2026-09-16"`

  - `"ce-project-tags-2026-10-09"`

  - `"efs-2026-10-01"`

  - `"google-managed-data-controls-2026-09-01"`

  - `"mcp-client-2026-11-21"`

  - `"platform-efs-attestation-2026-11-05"`

  - `"resumption-2026-10-08"`

  - `"thinking-display-titles-2026-12-01"`

  - `"user-profiles-billing-2026-10-01"`

#### Returns

- `BetaClaudeTagDeletedBundleCredential object`

  Confirms that a credential was deleted.

  - `type: "bundle_credential_deleted"`

  - `bundle_credential_id: string`

    The identifier of the deleted credential.

#### Errors

Any method can also return the general [HTTP errors](https://platform.claude.com/docs/en/api/errors?sdk=http).

Each code below is the value of `error.details.error_code` in the response body.

- `bundle_attachment_not_supported` (HTTP status 400)

  The Bundle has an attachment this API does not support editing, so the Bundle can be changed only in claude.ai.

- `bundle_on_call` (HTTP status 400)

  This Bundle is managed in claude.ai and can't be changed through the API.

- `credential_read_only` (HTTP status 400)

  The credential is read-only through this API. Change it in claude.ai.

- `api_key_scope_missing` (HTTP status 403)

  The API key lacks the scope the request needs: `read:claude_tag` for a read, `write:claude_tag` for a change.

- `claude_tag_credentials_not_enabled` (HTTP status 403)

  Bundle Credentials are not enabled for the organization. An organization owner can delete the credential in claude.ai.

- `claude_tag_writes_not_enabled` (HTTP status 403)

  Changes through the Claude Tag API are not enabled for the organization.

- `compliance_configuration_restricted` (HTTP status 403)

  The organization's compliance configuration does not let Claude Tag store anything new.

- `organization_level_scoped_api_key_required` (HTTP status 403)

  The credential that authenticated the request is not a scoped API key bound at the organization level.

- `slack_channel_set_up_settings_conflict` (HTTP status 409)

  The request set up the channel, and something else then changed or removed it. None of `settings` was stored.
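
A client can branch on these codes instead of on the HTTP status alone, because several codes share a status. The following is a minimal sketch. The helpers `error_code` and `next_step` and the sample body are hypothetical, and the `sed` extraction assumes the body holds a single `error_code` key.

```bash
# Hypothetical helper: read a JSON error body on stdin and print its error_code.
# Assumption: the body holds one "error_code" key with a plain string value.
error_code() {
  tr -d '\n' | sed -n 's/.*"error_code"[[:space:]]*:[[:space:]]*"\([^"]*\)".*/\1/p'
}

# Hypothetical helper: map an error code to a suggested next step.
next_step() {
  case "$1" in
    bundle_attachment_not_supported|bundle_on_call|credential_read_only)
      echo "make the change in claude.ai" ;;
    claude_tag_credentials_not_enabled)
      echo "ask an organization owner to delete the credential in claude.ai" ;;
    api_key_scope_missing)
      echo "use an API key with the write:claude_tag scope" ;;
    organization_level_scoped_api_key_required)
      echo "use a scoped API key bound at the organization level" ;;
    *)
      echo "see the error list" ;;
  esac
}

# Hypothetical body, reduced to the error.details.error_code path.
body='{"error": {"details": {"error_code": "credential_read_only"}}}'
next_step "$(printf '%s' "$body" | error_code)"
# prints: make the change in claude.ai
```

A real JSON parser is more robust than `sed` for production use.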

#### Example

```bash
curl https://api.anthropic.com/v1/organizations/claude_tag/bundles/$BUNDLE_ID/credentials/$CREDENTIAL_ID \
    -X DELETE \
    -H 'anthropic-version: 2026-10-21' \
    -H 'anthropic-beta: experimental-claude-tag-2026-10-21' \
    -H "Authorization: Bearer $ANTHROPIC_API_KEY"
```

##### Response (200)

```json
{
  "bundle_credential_id": "bundle_credential_id",
  "type": "bundle_credential_deleted"
}
```

## Bundles › Domains

### List Bundle Domains

**GET** `/v1/organizations/claude_tag/bundles/{bundle_id}/domains`

List the hosts that a Bundle allows or blocks, newest first by `created_at`.

#### Path parameters

- `bundle_id: string`

  The Bundle's identifier, starting with `capp_`.

#### Query parameters

- `limit: optional number`

  Number of items to return per page, between 1 and 100. Defaults to 20.

  format: int32, maximum: 100

- `page: optional string`

  Opaque cursor from a previous response's `next_page`.

#### Headers

- `"anthropic-version": optional string`

  The version of the Claude API you want to use.

  Read more about versioning and our version history [here](https://platform.claude.com/docs/en/api/versioning?sdk=http).

- `"anthropic-beta": optional array of AnthropicBeta`

  This endpoint is in beta: requests must send `experimental-claude-tag-2026-10-21` in this header.

  - `string`

  - `"computer-use-2024-10-22"`

  - `"computer-use-2025-01-24"`

  - `"output-128k-2025-02-19"`

  - `"mcp-client-2025-04-04"`

  - `"mcp-client-2025-11-20"`

  - `"dev-full-thinking-2025-05-14"`

  - `"interleaved-thinking-2025-05-14"`

  - `"code-execution-2025-05-22"`

  - `"context-1m-2025-08-07"`

  - `"context-management-2025-06-27"`

  - `"model-context-window-exceeded-2025-08-26"`

  - `"fast-mode-2026-02-01"`

  - `"output-300k-2026-03-24"`

  - `"user-profiles-2026-03-24"`

  - `"user-profiles-2026-08-18"`

  - `"user-profiles-2026-09-04"`

  - `"advisor-tool-2026-03-01"`

  - `"managed-agents-2026-04-01"`

  - `"dreaming-2026-04-21"`

  - `"thinking-token-count-2026-05-13"`

  - `"server-side-fallback-2026-06-01"`

  - `"server-side-fallback-2026-07-01"`

  - `"fallback-credit-2026-06-01"`

  - `"fallback-credit-2026-07-01"`

  - `"agent-memory-2026-07-22"`

  - `"mid-conversation-tool-changes-2026-07-01"`

  - `"compact-2026-01-12"`

  - `"computer-use-2025-11-24"`

  - `"mcp-tunnels-2026-06-22"`

  - `"structured-outputs-2025-11-13"`

  - `"task-budgets-2026-03-13"`

  - `"thinking-display-updates-2026-08-18"`

  - `"mid-conversation-output-config-2026-07-01"`

  - `"thinking-binding-controls-2026-08-01"`

  - `"mid-conversation-system-clear-at-2026-08-21"`

  - `"compact-2026-09-04"`

  - `"inline-tools-2026-09-15"`

  - `"mcp-client-2026-09-15"`

  - `"ce-plugins-2026-09-01"`

  - `"spend-limit-reads-2026-09-26"`

  - `"telemetry-destinations-2026-08-11"`

  - `"webhooks-2026-10-07"`

  - `"admin-user-sign-out-2026-10-08"`

  - `"message-threads-2026-08-12"`

  - `"analytics-usage-cost-2026-08-24"`

  - `"experimental-claude-tag-2026-10-21"`

  - `"admin-ip-allowlist-2026-10-22"`

  - `"ce-claude-code-managed-settings-2026-10-06"`

  - `"ce-connectors-2026-09-16"`

  - `"ce-project-tags-2026-10-09"`

  - `"efs-2026-10-01"`

  - `"google-managed-data-controls-2026-09-01"`

  - `"mcp-client-2026-11-21"`

  - `"platform-efs-attestation-2026-11-05"`

  - `"resumption-2026-10-08"`

  - `"thinking-display-titles-2026-12-01"`

  - `"user-profiles-billing-2026-10-01"`

#### Returns

- `data: array of BetaClaudeTagBundleDomain`

  Bundle Domains on this page, newest first.

  - `type: "bundle_domain"`

  - `id: string`

    The Bundle Domain's identifier. Starts with `apr_`.

  - `action: BetaClaudeTagBundleDomainAction`

    What happens to the requests that `match` covers.

    - `BetaClaudeTagBundleDomainAllow object`

      Let the requests through.

      - `type: "allow"`

    - `BetaClaudeTagBundleDomainBlock object`

      Refuse the requests.

      - `type: "block"`

  - `bundle_id: string`

    The Bundle's identifier. Starts with `capp_`.

  - `created_at: string`

    Time the Bundle Domain was created.

    format: date-time

  - `match: BetaClaudeTagBundleDomainMatch`

    The requests that the Bundle Domain covers.

    - `condition: string or null`

      A CEL expression that the requests must also satisfy. Null when there is none. This API cannot set it.

    - `hosts: array of string`

      The hosts. An entry is a hostname, or `*.` followed by a domain, which covers the hosts under that domain and not the domain itself. `["*"]` covers every host. Never empty.

    - `methods: array of BetaClaudeTagBundleDomainMethod or null`

      The HTTP methods. Null covers every method.

      - `"GET"`

      - `"HEAD"`

      - `"POST"`

      - `"PUT"`

      - `"PATCH"`

      - `"DELETE"`

      - `"OPTIONS"`

    - `path_patterns: array of string or null`

      RE2 regular expressions for the paths. Null covers every path.

    - `ports: array of number or null`

      The port numbers. Null covers every port.

  - `read_only: boolean`

    True when this API cannot update or delete the Bundle Domain.

  - `updated_at: string`

    Time of the last change to the Bundle Domain.

    format: date-time

- `next_page: string or null`

  Cursor for the next page. Null on the last page.
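
The rules for a `hosts` entry can be sketched as a local check. This illustrates the description above and is not the service's implementation. The helper `host_matches` is hypothetical.

```bash
# Hypothetical helper: succeed when a hosts entry ($1) covers a host ($2).
# "*." covers the hosts under the domain and not the domain itself.
host_matches() {
  local entry="$1" host="$2" suffix
  case "$entry" in
    '*')
      # A bare "*" covers every host.
      return 0 ;;
    '*.'*)
      # Drop the leading "*" and keep the dot, for example ".example.com".
      suffix="${entry#?}"
      # Require at least one character before the suffix.
      case "$host" in
        ?*"$suffix") return 0 ;;
        *) return 1 ;;
      esac ;;
    *)
      # Any other entry is an exact hostname.
      [ "$host" = "$entry" ] ;;
  esac
}

for candidate in docs.example.com example.com; do
  if host_matches '*.example.com' "$candidate"; then
    echo "$candidate: covered"
  else
    echo "$candidate: not covered"
  fi
done
# docs.example.com: covered
# example.com: not covered
```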

#### Errors

Any method can also return the general [HTTP errors](https://platform.claude.com/docs/en/api/errors?sdk=http).

Each code below is the value of `error.details.error_code` in the response body.

- `api_key_scope_missing` (HTTP status 403)

  The API key lacks the scope the request needs: `read:claude_tag` for a read, `write:claude_tag` for a change.

- `claude_tag_writes_not_enabled` (HTTP status 403)

  Changes through the Claude Tag API are not enabled for the organization.

- `compliance_configuration_restricted` (HTTP status 403)

  The organization's compliance configuration does not let Claude Tag store anything new.

- `organization_level_scoped_api_key_required` (HTTP status 403)

  The credential that authenticated the request is not a scoped API key bound at the organization level.

#### Example

```bash
curl https://api.anthropic.com/v1/organizations/claude_tag/bundles/$BUNDLE_ID/domains \
    -H 'anthropic-version: 2026-10-21' \
    -H 'anthropic-beta: experimental-claude-tag-2026-10-21' \
    -H "Authorization: Bearer $ANTHROPIC_API_KEY"
```

##### Response (200)

```json
{
  "data": [
    {
      "id": "apr_01SvpyRQK3nN6eH9uhRA7n1q",
      "action": {
        "type": "allow"
      },
      "bundle_id": "capp_011CZkZjLP1cWxj5EtMmdgbq",
      "created_at": "2026-12-01T17:00:00Z",
      "match": {
        "condition": null,
        "hosts": [
          "example.com"
        ],
        "methods": [
          "GET",
          "HEAD",
          "OPTIONS"
        ],
        "path_patterns": [
          "^/docs(/|$)"
        ],
        "ports": [
          443
        ]
      },
      "read_only": false,
      "type": "bundle_domain",
      "updated_at": "2026-12-01T17:00:00Z"
    }
  ],
  "next_page": "next_page"
}
```
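
To read every Bundle Domain, pass each response's `next_page` back as `page` until it is null. The following is a minimal sketch. The function `list_domains` is hypothetical, `BUNDLE_ID` and `ANTHROPIC_API_KEY` are assumed to be set, and the `sed` extraction assumes the cursor contains no double quotes.

```bash
# Hypothetical helper: print the JSON body of every page, in order.
# Assumption: BUNDLE_ID and ANTHROPIC_API_KEY are set in the environment.
list_domains() {
  local url="https://api.anthropic.com/v1/organizations/claude_tag/bundles/$BUNDLE_ID/domains"
  local page="" body
  while :; do
    # Send the page parameter only after a response has supplied a cursor.
    if [ -n "$page" ]; then
      set -- --data-urlencode "page=$page"
    else
      set --
    fi
    # -G moves the encoded data into the query string of a GET request.
    body=$(curl -sS --fail -G "$url" --data-urlencode 'limit=100' "$@" \
        -H 'anthropic-version: 2026-10-21' \
        -H 'anthropic-beta: experimental-claude-tag-2026-10-21' \
        -H "Authorization: Bearer $ANTHROPIC_API_KEY") || return 1
    printf '%s\n' "$body"
    # A null next_page has no quoted value, so page becomes empty.
    # Assumption: the cursor contains no double quotes.
    page=$(printf '%s' "$body" | tr -d '\n' |
        sed -n 's/.*"next_page"[[:space:]]*:[[:space:]]*"\([^"]*\)".*/\1/p')
    [ -n "$page" ] || break
  done
}
```

The cursor is opaque, so the sketch URL-encodes it and never parses it.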

### Create Bundle Domain

**POST** `/v1/organizations/claude_tag/bundles/{bundle_id}/domains`

Allow or block requests in the sessions that can use a Bundle. In an Anthropic-hosted environment, the rule does not apply to Claude's fetch tool, or to API requests and Git operations on GitHub. A Bundle attached closer to the channel can override a block.

By default, allowing a named host covers only `GET`, `HEAD`, and `OPTIONS`, and it stops other methods that only the environment allowed.

You can send the request again after a timeout or a 5xx error. If the earlier attempt stored the Bundle Domain, the retry returns 409.
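
The retry behavior can be sketched as a small loop. The function `create_domain`, the three attempts, the 30-second timeout, and the linear backoff are assumptions for illustration. The sketch also assumes that a 409 from this endpoint means `domain_already_exists`.

```bash
# Hypothetical helper: create a Bundle Domain from a JSON body ($1), with retries.
# Assumption: BUNDLE_ID and ANTHROPIC_API_KEY are set in the environment.
create_domain() {
  local body="$1" attempt status
  # Assumption: three attempts and a 30-second timeout are illustrative values.
  for attempt in 1 2 3; do
    # Capture only the HTTP status. Any curl failure, such as a timeout, becomes 000.
    status=$(curl -sS -o /dev/null -w '%{http_code}' --max-time 30 \
        "https://api.anthropic.com/v1/organizations/claude_tag/bundles/$BUNDLE_ID/domains" \
        -H 'Content-Type: application/json' \
        -H 'anthropic-version: 2026-10-21' \
        -H 'anthropic-beta: experimental-claude-tag-2026-10-21' \
        -H "Authorization: Bearer $ANTHROPIC_API_KEY" \
        -d "$body") || status=000
    case "$status" in
      2??) echo "created"; return 0 ;;
      # Assumption: 409 means a rule with this match and action already exists.
      409) echo "already stored"; return 0 ;;
      # No response or a server error: wait, then send the same body again.
      000|5??) sleep "$attempt" ;;
      *) echo "failed with HTTP $status" >&2; return 1 ;;
    esac
  done
  echo "gave up after $attempt attempts" >&2
  return 1
}
```

Treating 409 as success fits here because the rule exists either way. To get its `id`, list the Bundle's domains.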

#### Path parameters

- `bundle_id: string`

  The Bundle's identifier, starting with `capp_`.

#### Headers

- `"anthropic-version": optional string`

  The version of the Claude API you want to use.

  Read more about versioning and our version history [here](https://platform.claude.com/docs/en/api/versioning?sdk=http).

- `"anthropic-beta": optional array of AnthropicBeta`

  This endpoint is in beta: requests must send `experimental-claude-tag-2026-10-21` in this header.

  - `string`

  - `"computer-use-2024-10-22"`

  - `"computer-use-2025-01-24"`

  - `"output-128k-2025-02-19"`

  - `"mcp-client-2025-04-04"`

  - `"mcp-client-2025-11-20"`

  - `"dev-full-thinking-2025-05-14"`

  - `"interleaved-thinking-2025-05-14"`

  - `"code-execution-2025-05-22"`

  - `"context-1m-2025-08-07"`

  - `"context-management-2025-06-27"`

  - `"model-context-window-exceeded-2025-08-26"`

  - `"fast-mode-2026-02-01"`

  - `"output-300k-2026-03-24"`

  - `"user-profiles-2026-03-24"`

  - `"user-profiles-2026-08-18"`

  - `"user-profiles-2026-09-04"`

  - `"advisor-tool-2026-03-01"`

  - `"managed-agents-2026-04-01"`

  - `"dreaming-2026-04-21"`

  - `"thinking-token-count-2026-05-13"`

  - `"server-side-fallback-2026-06-01"`

  - `"server-side-fallback-2026-07-01"`

  - `"fallback-credit-2026-06-01"`

  - `"fallback-credit-2026-07-01"`

  - `"agent-memory-2026-07-22"`

  - `"mid-conversation-tool-changes-2026-07-01"`

  - `"compact-2026-01-12"`

  - `"computer-use-2025-11-24"`

  - `"mcp-tunnels-2026-06-22"`

  - `"structured-outputs-2025-11-13"`

  - `"task-budgets-2026-03-13"`

  - `"thinking-display-updates-2026-08-18"`

  - `"mid-conversation-output-config-2026-07-01"`

  - `"thinking-binding-controls-2026-08-01"`

  - `"mid-conversation-system-clear-at-2026-08-21"`

  - `"compact-2026-09-04"`

  - `"inline-tools-2026-09-15"`

  - `"mcp-client-2026-09-15"`

  - `"ce-plugins-2026-09-01"`

  - `"spend-limit-reads-2026-09-26"`

  - `"telemetry-destinations-2026-08-11"`

  - `"webhooks-2026-10-07"`

  - `"admin-user-sign-out-2026-10-08"`

  - `"message-threads-2026-08-12"`

  - `"analytics-usage-cost-2026-08-24"`

  - `"experimental-claude-tag-2026-10-21"`

  - `"admin-ip-allowlist-2026-10-22"`

  - `"ce-claude-code-managed-settings-2026-10-06"`

  - `"ce-connectors-2026-09-16"`

  - `"ce-project-tags-2026-10-09"`

  - `"efs-2026-10-01"`

  - `"google-managed-data-controls-2026-09-01"`

  - `"mcp-client-2026-11-21"`

  - `"platform-efs-attestation-2026-11-05"`

  - `"resumption-2026-10-08"`

  - `"thinking-display-titles-2026-12-01"`

  - `"user-profiles-billing-2026-10-01"`

#### Body parameters

- `action: BetaClaudeTagBundleDomainAction`

  What happens to the requests that `match` covers.

  - `BetaClaudeTagBundleDomainAllow object`

    Let the requests through.

    - `type: "allow"`

  - `BetaClaudeTagBundleDomainBlock object`

    Refuse the requests.

    - `type: "block"`

- `match: BetaClaudeTagBundleDomainMatchParam`

  The requests to cover.

  - `hosts: array of string`

    The hosts. An entry is a hostname, or `*.` followed by a domain. `*.example.com` does not cover `example.com` itself. To allow every host, send `["*"]`. You cannot use `*` in a block or with other hosts.

  - `methods: optional array of BetaClaudeTagBundleDomainMethod or null`

    The HTTP methods. Null covers every method, including `POST` and `DELETE`. Defaults to `GET`, `HEAD`, and `OPTIONS` for an allow and to every method for a block.

    - `"GET"`

    - `"HEAD"`

    - `"POST"`

    - `"PUT"`

    - `"PATCH"`

    - `"DELETE"`

    - `"OPTIONS"`

  - `path_patterns: optional array of string or null`

    RE2 regular expressions for the paths. A pattern can match anywhere in the path. Null, the default, covers every path.

  - `ports: optional array of number or null`

    The port numbers. Defaults to `[443]` for an allow and to null (every port) for a block. It cannot be null for an allow.
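
Because a pattern in `path_patterns` can match anywhere in the path, an unanchored pattern can cover more than intended. The following sketch swaps in `grep -E` (POSIX extended regular expressions) for RE2, assuming the two agree on these simple patterns. The helper `path_matches` and the sample paths are hypothetical.

```bash
# Hypothetical helper: succeed when a pattern ($1) matches somewhere in a path ($2).
# Assumption: grep -E stands in for RE2; the two differ on more advanced syntax.
path_matches() {
  printf '%s\n' "$2" | grep -Eq -- "$1"
}

# Compare an unanchored pattern with an anchored one on hypothetical paths.
for pattern in '/docs' '^/docs(/|$)'; do
  for request_path in /docs /docs/intro /docsearch /api/docs; do
    if path_matches "$pattern" "$request_path"; then
      echo "$pattern matches $request_path"
    fi
  done
done
```

`/docs` matches all four paths. `^/docs(/|$)` matches only `/docs` and `/docs/intro`.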

#### Returns

- `BetaClaudeTagBundleDomain object`

  A network rule of a Bundle. It allows or blocks requests in the sessions that can use the Bundle.

  - `type: "bundle_domain"`

  - `id: string`

    The Bundle Domain's identifier. Starts with `apr_`.

  - `action: BetaClaudeTagBundleDomainAction`

    What happens to the requests that `match` covers.

    - `BetaClaudeTagBundleDomainAllow object`

      Let the requests through.

      - `type: "allow"`

    - `BetaClaudeTagBundleDomainBlock object`

      Refuse the requests.

      - `type: "block"`

  - `bundle_id: string`

    The Bundle's identifier. Starts with `capp_`.

  - `created_at: string`

    Time the Bundle Domain was created.

    format: date-time

  - `match: BetaClaudeTagBundleDomainMatch`

    The requests that the Bundle Domain covers.

    - `condition: string or null`

      A CEL expression that the requests must also satisfy. Null when there is none. This API cannot set it.

    - `hosts: array of string`

      The hosts. An entry is a hostname, or `*.` followed by a domain, which covers the hosts under that domain and not the domain itself. `["*"]` covers every host. Never empty.

    - `methods: array of BetaClaudeTagBundleDomainMethod or null`

      The HTTP methods. Null covers every method.

      - `"GET"`

      - `"HEAD"`

      - `"POST"`

      - `"PUT"`

      - `"PATCH"`

      - `"DELETE"`

      - `"OPTIONS"`

    - `path_patterns: array of string or null`

      RE2 regular expressions for the paths. Null covers every path.

    - `ports: array of number or null`

      The port numbers. Null covers every port.

  - `read_only: boolean`

    True when this API cannot update or delete the Bundle Domain.

  - `updated_at: string`

    Time of the last change to the Bundle Domain.

    format: date-time

#### Errors

Any method can also return the general [HTTP errors](https://platform.claude.com/docs/en/api/errors?sdk=http).

Each code below is the value of `error.details.error_code` in the response body.

- `bundle_attachment_not_supported` (HTTP status 400)

  The Bundle has an attachment this API does not support editing, so the Bundle can be changed only in claude.ai.

- `bundle_on_call` (HTTP status 400)

  This Bundle is managed in claude.ai and can't be changed through the API.

- `cmek_not_ruled_out` (HTTP status 400)

  The request is not supported for an organization that may use customer-managed encryption keys.

- `cmek_operation_unsupported` (HTTP status 400)

  The request is not supported for an organization that uses customer-managed encryption keys.

- `credential_host_restricted` (HTTP status 400)

  The organization has a network rule that blocks, or requires approval for, requests to a host in the request.

- `domain_limit_exceeded` (HTTP status 400)

  The Bundle already holds the maximum number of Bundle Domains. Only a create request returns this code.

- `api_key_scope_missing` (HTTP status 403)

  The API key lacks the scope the request needs: `read:claude_tag` for a read, `write:claude_tag` for a change.

- `claude_tag_writes_not_enabled` (HTTP status 403)

  Changes through the Claude Tag API are not enabled for the organization.

- `compliance_configuration_restricted` (HTTP status 403)

  The organization's compliance configuration does not let Claude Tag store anything new.

- `organization_level_scoped_api_key_required` (HTTP status 403)

  The credential that authenticated the request is not a scoped API key bound at the organization level.

- `remote_sessions_not_enabled` (HTTP status 403)

  Remote sessions are not enabled for the organization.

- `domain_already_exists` (HTTP status 409)

  Another Bundle Domain of the Bundle has the same `match` and `action`.

#### Example

```bash
curl https://api.anthropic.com/v1/organizations/claude_tag/bundles/$BUNDLE_ID/domains \
    -H 'Content-Type: application/json' \
    -H 'anthropic-version: 2026-10-21' \
    -H 'anthropic-beta: experimental-claude-tag-2026-10-21' \
    -H "Authorization: Bearer $ANTHROPIC_API_KEY" \
    -d '{
          "action": {
            "type": "allow"
          },
          "match": {
            "hosts": [
              "example.com"
            ]
          }
        }'
```

##### Response (200)

```json
{
  "id": "apr_01SvpyRQK3nN6eH9uhRA7n1q",
  "action": {
    "type": "allow"
  },
  "bundle_id": "capp_011CZkZjLP1cWxj5EtMmdgbq",
  "created_at": "2026-12-01T17:00:00Z",
  "match": {
    "condition": null,
    "hosts": [
      "example.com"
    ],
    "methods": [
      "GET",
      "HEAD",
      "OPTIONS"
    ],
    "path_patterns": [
      "^/docs(/|$)"
    ],
    "ports": [
      443
    ]
  },
  "read_only": false,
  "type": "bundle_domain",
  "updated_at": "2026-12-01T17:00:00Z"
}
```
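
A block uses the same endpoint. The following sketch blocks a domain and its subdomains and leaves out `methods`, `path_patterns`, and `ports`, so the block defaults (every method, path, and port) apply. The function `block_domain` is hypothetical, and it assumes the domain name needs no JSON escaping.

```bash
# Hypothetical helper: block a domain ($1) and the hosts under it.
# Assumption: BUNDLE_ID and ANTHROPIC_API_KEY are set, and $1 is a plain hostname.
block_domain() {
  # "*.domain" does not cover the domain itself, so the body sends both entries.
  curl -sS "https://api.anthropic.com/v1/organizations/claude_tag/bundles/$BUNDLE_ID/domains" \
      -H 'Content-Type: application/json' \
      -H 'anthropic-version: 2026-10-21' \
      -H 'anthropic-beta: experimental-claude-tag-2026-10-21' \
      -H "Authorization: Bearer $ANTHROPIC_API_KEY" \
      -d "{\"action\": {\"type\": \"block\"}, \"match\": {\"hosts\": [\"$1\", \"*.$1\"]}}"
}
```

For example, `block_domain example.com` sends `example.com` and `*.example.com` as the hosts.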

### Get Bundle Domain

**GET** `/v1/organizations/claude_tag/bundles/{bundle_id}/domains/{domain_id}`

Get one Bundle Domain.

#### Path parameters

- `bundle_id: string`

  The Bundle's identifier, starting with `capp_`.

- `domain_id: string`

  The Bundle Domain's identifier, starting with `apr_`.

#### Headers

- `"anthropic-version": optional string`

  The version of the Claude API you want to use.

  Read more about versioning and our version history [here](https://platform.claude.com/docs/en/api/versioning?sdk=http).

- `"anthropic-beta": optional array of AnthropicBeta`

  This endpoint is in beta: requests must send `experimental-claude-tag-2026-10-21` in this header.

  - `string`

  - `"computer-use-2024-10-22"`

  - `"computer-use-2025-01-24"`

  - `"output-128k-2025-02-19"`

  - `"mcp-client-2025-04-04"`

  - `"mcp-client-2025-11-20"`

  - `"dev-full-thinking-2025-05-14"`

  - `"interleaved-thinking-2025-05-14"`

  - `"code-execution-2025-05-22"`

  - `"context-1m-2025-08-07"`

  - `"context-management-2025-06-27"`

  - `"model-context-window-exceeded-2025-08-26"`

  - `"fast-mode-2026-02-01"`

  - `"output-300k-2026-03-24"`

  - `"user-profiles-2026-03-24"`

  - `"user-profiles-2026-08-18"`

  - `"user-profiles-2026-09-04"`

  - `"advisor-tool-2026-03-01"`

  - `"managed-agents-2026-04-01"`

  - `"dreaming-2026-04-21"`

  - `"thinking-token-count-2026-05-13"`

  - `"server-side-fallback-2026-06-01"`

  - `"server-side-fallback-2026-07-01"`

  - `"fallback-credit-2026-06-01"`

  - `"fallback-credit-2026-07-01"`

  - `"agent-memory-2026-07-22"`

  - `"mid-conversation-tool-changes-2026-07-01"`

  - `"compact-2026-01-12"`

  - `"computer-use-2025-11-24"`

  - `"mcp-tunnels-2026-06-22"`

  - `"structured-outputs-2025-11-13"`

  - `"task-budgets-2026-03-13"`

  - `"thinking-display-updates-2026-08-18"`

  - `"mid-conversation-output-config-2026-07-01"`

  - `"thinking-binding-controls-2026-08-01"`

  - `"mid-conversation-system-clear-at-2026-08-21"`

  - `"compact-2026-09-04"`

  - `"inline-tools-2026-09-15"`

  - `"mcp-client-2026-09-15"`

  - `"ce-plugins-2026-09-01"`

  - `"spend-limit-reads-2026-09-26"`

  - `"telemetry-destinations-2026-08-11"`

  - `"webhooks-2026-10-07"`

  - `"admin-user-sign-out-2026-10-08"`

  - `"message-threads-2026-08-12"`

  - `"analytics-usage-cost-2026-08-24"`

  - `"experimental-claude-tag-2026-10-21"`

  - `"admin-ip-allowlist-2026-10-22"`

  - `"ce-claude-code-managed-settings-2026-10-06"`

  - `"ce-connectors-2026-09-16"`

  - `"ce-project-tags-2026-10-09"`

  - `"efs-2026-10-01"`

  - `"google-managed-data-controls-2026-09-01"`

  - `"mcp-client-2026-11-21"`

  - `"platform-efs-attestation-2026-11-05"`

  - `"resumption-2026-10-08"`

  - `"thinking-display-titles-2026-12-01"`

  - `"user-profiles-billing-2026-10-01"`

#### Returns

- `BetaClaudeTagBundleDomain object`

  A network rule of a Bundle. It allows or blocks requests in the sessions that can use the Bundle.

  - `type: "bundle_domain"`

  - `id: string`

    The Bundle Domain's identifier. Starts with `apr_`.

  - `action: BetaClaudeTagBundleDomainAction`

    What happens to the requests that `match` covers.

    - `BetaClaudeTagBundleDomainAllow object`

      Let the requests through.

      - `type: "allow"`

    - `BetaClaudeTagBundleDomainBlock object`

      Refuse the requests.

      - `type: "block"`

  - `bundle_id: string`

    The Bundle's identifier. Starts with `capp_`.

  - `created_at: string`

    Time the Bundle Domain was created.

    format: date-time

  - `match: BetaClaudeTagBundleDomainMatch`

    The requests that the Bundle Domain covers.

    - `condition: string or null`

      A CEL expression that the requests must also satisfy. Null when there is none. This API cannot set it.

    - `hosts: array of string`

      The hosts. An entry is a hostname, or `*.` followed by a domain, which covers the hosts under that domain and not the domain itself. `["*"]` covers every host. Never empty.

    - `methods: array of BetaClaudeTagBundleDomainMethod or null`

      The HTTP methods. Null covers every method.

      - `"GET"`

      - `"HEAD"`

      - `"POST"`

      - `"PUT"`

      - `"PATCH"`

      - `"DELETE"`

      - `"OPTIONS"`

    - `path_patterns: array of string or null`

      RE2 regular expressions for the paths. Null covers every path.

    - `ports: array of number or null`

      The port numbers. Null covers every port.

  - `read_only: boolean`

    True when this API cannot update or delete the Bundle Domain.

  - `updated_at: string`

    Time of the last change to the Bundle Domain.

    format: date-time

#### Errors

Any method can also return the general [HTTP errors](https://platform.claude.com/docs/en/api/errors?sdk=http).

Each code below is the value of `error.details.error_code` in the response body.

- `api_key_scope_missing` (HTTP status 403)

  The API key lacks the scope the request needs: `read:claude_tag` for a read, `write:claude_tag` for a change.

- `claude_tag_writes_not_enabled` (HTTP status 403)

  Changes through the Claude Tag API are not enabled for the organization.

- `compliance_configuration_restricted` (HTTP status 403)

  The organization's compliance configuration does not let Claude Tag store anything new.

- `organization_level_scoped_api_key_required` (HTTP status 403)

  The credential that authenticated the request is not a scoped API key bound at the organization level.

#### Example

```bash
curl https://api.anthropic.com/v1/organizations/claude_tag/bundles/$BUNDLE_ID/domains/$DOMAIN_ID \
    -H 'anthropic-version: 2026-10-21' \
    -H 'anthropic-beta: experimental-claude-tag-2026-10-21' \
    -H "Authorization: Bearer $ANTHROPIC_API_KEY"
```

##### Response (200)

```json
{
  "id": "apr_01SvpyRQK3nN6eH9uhRA7n1q",
  "action": {
    "type": "allow"
  },
  "bundle_id": "capp_011CZkZjLP1cWxj5EtMmdgbq",
  "created_at": "2026-12-01T17:00:00Z",
  "match": {
    "condition": null,
    "hosts": [
      "example.com"
    ],
    "methods": [
      "GET",
      "HEAD",
      "OPTIONS"
    ],
    "path_patterns": [
      "^/docs(/|$)"
    ],
    "ports": [
      443
    ]
  },
  "read_only": false,
  "type": "bundle_domain",
  "updated_at": "2026-12-01T17:00:00Z"
}
```
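
One use of this endpoint is to check `read_only` before an update or a delete. The following is a minimal sketch. The function `domain_is_editable` and its exit codes are hypothetical, and it uses a text search instead of a JSON parser.

```bash
# Hypothetical helper for a Bundle Domain id ($1).
# Exit status: 0 when read_only is false, 1 otherwise, 2 when the request fails.
# Assumption: BUNDLE_ID and ANTHROPIC_API_KEY are set in the environment.
domain_is_editable() {
  local body
  body=$(curl -sS --fail \
      "https://api.anthropic.com/v1/organizations/claude_tag/bundles/$BUNDLE_ID/domains/$1" \
      -H 'anthropic-version: 2026-10-21' \
      -H 'anthropic-beta: experimental-claude-tag-2026-10-21' \
      -H "Authorization: Bearer $ANTHROPIC_API_KEY") || return 2
  # Remove whitespace so the search works on compact and indented JSON.
  printf '%s' "$body" | tr -d '[:space:]' | grep -q '"read_only":false'
}
```

A false `read_only` does not guarantee that a change succeeds, because other errors, such as a missing `write:claude_tag` scope, can still apply.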

### Update Bundle Domain

**POST** `/v1/organizations/claude_tag/bundles/{bundle_id}/domains/{domain_id}`

Change a Bundle Domain. It keeps its identifier. A field you leave out is unchanged, including a field inside `match`. A request that changes `action` must also send `ports`, `methods`, and `path_patterns`.
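
The following sketch turns an allow into a block. The function `switch_to_block` is hypothetical. It assumes that an explicit null counts as sending a field, and that the existing `hosts` list is not `["*"]`, which a block cannot use.

```bash
# Hypothetical helper: change a Bundle Domain ($1) to a block and keep its hosts.
# Assumptions: BUNDLE_ID and ANTHROPIC_API_KEY are set, an explicit null counts
# as sending the field, and the current hosts list is not ["*"].
switch_to_block() {
  # The action changes, so ports, methods, and path_patterns are all sent.
  # Null covers every port, method, and path. hosts is left out and stays unchanged.
  curl -sS "https://api.anthropic.com/v1/organizations/claude_tag/bundles/$BUNDLE_ID/domains/$1" \
      -H 'Content-Type: application/json' \
      -H 'anthropic-version: 2026-10-21' \
      -H 'anthropic-beta: experimental-claude-tag-2026-10-21' \
      -H "Authorization: Bearer $ANTHROPIC_API_KEY" \
      -d '{
            "action": {
              "type": "block"
            },
            "match": {
              "methods": null,
              "path_patterns": null,
              "ports": null
            }
          }'
}
```

A change from a block to an allow needs a list such as `[443]` for `ports`, because `ports` cannot be null for an allow.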

#### Path parameters

- `bundle_id: string`

  The Bundle's identifier, starting with `capp_`.

- `domain_id: string`

  The Bundle Domain's identifier, starting with `apr_`.

#### Headers

- `"anthropic-version": optional string`

  The version of the Claude API you want to use.

  Read more about versioning and our version history [here](https://platform.claude.com/docs/en/api/versioning?sdk=http).

- `"anthropic-beta": optional array of AnthropicBeta`

  This endpoint is in beta: requests must send `experimental-claude-tag-2026-10-21` in this header.

  - `string`

  - `"computer-use-2024-10-22"`

  - `"computer-use-2025-01-24"`

  - `"output-128k-2025-02-19"`

  - `"mcp-client-2025-04-04"`

  - `"mcp-client-2025-11-20"`

  - `"dev-full-thinking-2025-05-14"`

  - `"interleaved-thinking-2025-05-14"`

  - `"code-execution-2025-05-22"`

  - `"context-1m-2025-08-07"`

  - `"context-management-2025-06-27"`

  - `"model-context-window-exceeded-2025-08-26"`

  - `"fast-mode-2026-02-01"`

  - `"output-300k-2026-03-24"`

  - `"user-profiles-2026-03-24"`

  - `"user-profiles-2026-08-18"`

  - `"user-profiles-2026-09-04"`

  - `"advisor-tool-2026-03-01"`

  - `"managed-agents-2026-04-01"`

  - `"dreaming-2026-04-21"`

  - `"thinking-token-count-2026-05-13"`

  - `"server-side-fallback-2026-06-01"`

  - `"server-side-fallback-2026-07-01"`

  - `"fallback-credit-2026-06-01"`

  - `"fallback-credit-2026-07-01"`

  - `"agent-memory-2026-07-22"`

  - `"mid-conversation-tool-changes-2026-07-01"`

  - `"compact-2026-01-12"`

  - `"computer-use-2025-11-24"`

  - `"mcp-tunnels-2026-06-22"`

  - `"structured-outputs-2025-11-13"`

  - `"task-budgets-2026-03-13"`

  - `"thinking-display-updates-2026-08-18"`

  - `"mid-conversation-output-config-2026-07-01"`

  - `"thinking-binding-controls-2026-08-01"`

  - `"mid-conversation-system-clear-at-2026-08-21"`

  - `"compact-2026-09-04"`

  - `"inline-tools-2026-09-15"`

  - `"mcp-client-2026-09-15"`

  - `"ce-plugins-2026-09-01"`

  - `"spend-limit-reads-2026-09-26"`

  - `"telemetry-destinations-2026-08-11"`

  - `"webhooks-2026-10-07"`

  - `"admin-user-sign-out-2026-10-08"`

  - `"message-threads-2026-08-12"`

  - `"analytics-usage-cost-2026-08-24"`

  - `"experimental-claude-tag-2026-10-21"`

  - `"admin-ip-allowlist-2026-10-22"`

  - `"ce-claude-code-managed-settings-2026-10-06"`

  - `"ce-connectors-2026-09-16"`

  - `"ce-project-tags-2026-10-09"`

  - `"efs-2026-10-01"`

  - `"google-managed-data-controls-2026-09-01"`

  - `"mcp-client-2026-11-21"`

  - `"platform-efs-attestation-2026-11-05"`

  - `"resumption-2026-10-08"`

  - `"thinking-display-titles-2026-12-01"`

  - `"user-profiles-billing-2026-10-01"`

#### Body parameters

- `action: optional BetaClaudeTagBundleDomainAction`

  What happens to the requests that `match` covers.

  - `BetaClaudeTagBundleDomainAllow object`

    Let the requests through.

    - `type: "allow"`

  - `BetaClaudeTagBundleDomainBlock object`

    Refuse the requests.

    - `type: "block"`

- `match: optional BetaClaudeTagBundleDomainMatchUpdate`

  The requests to cover.

  - `hosts: optional array of string`

    The hosts. The list you send replaces the whole existing list. An entry is a hostname, or `*.` followed by a domain. `*.example.com` does not cover `example.com` itself. To allow every host, send `["*"]`. You cannot use `*` in a block or with other hosts.

  - `methods: optional array of BetaClaudeTagBundleDomainMethod or null`

    The HTTP methods. The list you send replaces the whole existing list. Null covers every method, including `POST` and `DELETE`.

    - `"GET"`

    - `"HEAD"`

    - `"POST"`

    - `"PUT"`

    - `"PATCH"`

    - `"DELETE"`

    - `"OPTIONS"`

  - `path_patterns: optional array of string or null`

    RE2 regular expressions for the paths. The list you send replaces the whole existing list. A pattern can match anywhere in the path. Null covers every path.

  - `ports: optional array of number or null`

    The port numbers. The list you send replaces the whole existing list. Null covers every port. It cannot be null for an allow.
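
Because each list field is sent whole, adding a host means sending the existing hosts along with the new one. The following sketch builds such a body and rejects `*` combined with other hosts. The helper `hosts_body` is hypothetical. It assumes hostnames need no JSON escaping, and it rejects an empty list because a stored `hosts` list is never empty.

```bash
# Hypothetical helper: print an update body that sets hosts to all arguments.
# Assumptions: hostnames need no JSON escaping, and an empty list is not valid.
hosts_body() {
  local list="" host
  [ "$#" -gt 0 ] || return 1
  for host in "$@"; do
    # "*" cannot be combined with other hosts.
    if [ "$host" = '*' ] && [ "$#" -gt 1 ]; then
      echo "* cannot be used with other hosts" >&2
      return 1
    fi
    # Add a comma separator before every entry except the first.
    list="${list:+$list, }\"$host\""
  done
  printf '{"match": {"hosts": [%s]}}\n' "$list"
}

# Keep the existing host and add the wildcard entry.
hosts_body example.com '*.example.com'
# prints: {"match": {"hosts": ["example.com", "*.example.com"]}}
```

The helper does not know the rule's `action`, so it does not check the separate rule that a block cannot use `*`.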

#### Returns

- `BetaClaudeTagBundleDomain object`

  A network rule of a Bundle. It allows or blocks requests in the sessions that can use the Bundle.

  - `type: "bundle_domain"`

  - `id: string`

    The Bundle Domain's identifier. Starts with `apr_`.

  - `action: BetaClaudeTagBundleDomainAction`

    What happens to the requests that `match` covers.

    - `BetaClaudeTagBundleDomainAllow object`

      Let the requests through.

      - `type: "allow"`

    - `BetaClaudeTagBundleDomainBlock object`

      Refuse the requests.

      - `type: "block"`

  - `bundle_id: string`

    The Bundle's identifier. Starts with `capp_`.

  - `created_at: string`

    Time the Bundle Domain was created.

    format: date-time

  - `match: BetaClaudeTagBundleDomainMatch`

    The requests that the Bundle Domain covers.

    - `condition: string or null`

      A CEL expression that the requests must also satisfy. Null when there is none. This API cannot set it.

    - `hosts: array of string`

      The hosts. An entry is a hostname, or `*.` followed by a domain, which covers the hosts under that domain and not the domain itself. `["*"]` covers every host. Never empty.

    - `methods: array of BetaClaudeTagBundleDomainMethod or null`

      The HTTP methods. Null covers every method.

      - `"GET"`

      - `"HEAD"`

      - `"POST"`

      - `"PUT"`

      - `"PATCH"`

      - `"DELETE"`

      - `"OPTIONS"`

    - `path_patterns: array of string or null`

      RE2 regular expressions for the paths. Null covers every path.

    - `ports: array of number or null`

      The port numbers. Null covers every port.

  - `read_only: boolean`

    True when this API cannot update or delete the Bundle Domain.

  - `updated_at: string`

    Time of the last change to the Bundle Domain.

    format: date-time

#### Errors

Any method can also return the general [HTTP errors](https://platform.claude.com/docs/en/api/errors?sdk=http).

Each code below is the value of `error.details.error_code` in the response body.

- `bundle_attachment_not_supported` (HTTP status 400)

  The Bundle has an attachment this API does not support editing, so the Bundle can be changed only in claude.ai.

- `bundle_on_call` (HTTP status 400)

  This Bundle is managed in claude.ai and can't be changed through the API.

- `cmek_not_ruled_out` (HTTP status 400)

  The request is not supported for an organization that may use customer-managed encryption keys.

- `cmek_operation_unsupported` (HTTP status 400)

  The request is not supported for an organization that uses customer-managed encryption keys.

- `credential_host_restricted` (HTTP status 400)

  The organization has a network rule that blocks, or requires approval for, requests to a host in the request.

- `domain_limit_exceeded` (HTTP status 400)

  The Bundle already holds the maximum number of Bundle Domains. Only a create request returns this code.

- `domain_read_only` (HTTP status 400)

  The Bundle Domain is read-only.

- `api_key_scope_missing` (HTTP status 403)

  The API key lacks the scope the request needs: `read:claude_tag` for a read, `write:claude_tag` for a change.

- `claude_tag_writes_not_enabled` (HTTP status 403)

  Changes through the Claude Tag API are not enabled for the organization.

- `compliance_configuration_restricted` (HTTP status 403)

  The organization's compliance configuration does not let Claude Tag store anything new.

- `organization_level_scoped_api_key_required` (HTTP status 403)

  The credential is not a scoped API key that is bound at the organization level.

- `remote_sessions_not_enabled` (HTTP status 403)

  Remote sessions are not enabled for the organization.

- `domain_already_exists` (HTTP status 409)

  Another Bundle Domain in this Bundle has the same `match` and `action`.

- `slack_channel_set_up_settings_conflict` (HTTP status 409)

  The request set up the channel, but something else then changed or removed it. None of `settings` was stored.
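
A script can branch on these codes. The following is a minimal sketch that reads `error.details.error_code` from a response body and suggests a next step. The helpers `error_code` and `next_step`, the suggested steps, and the trimmed sample body are hypothetical. The `sed` extraction assumes the key and its value are on the same line; a JSON parser is more robust.

```bash
# Hypothetical helper: print the first "error_code" value found on stdin.
# Assumption: the key and its value are on the same line.
error_code() {
  sed -n 's/.*"error_code"[[:space:]]*:[[:space:]]*"\([^"]*\)".*/\1/p' | head -n 1
}

# Hypothetical helper: map an error code to a suggested next step.
next_step() {
  case "$1" in
    bundle_attachment_not_supported|bundle_on_call)
      echo "change the Bundle in claude.ai" ;;
    api_key_scope_missing)
      echo "use a key with the write:claude_tag scope" ;;
    organization_level_scoped_api_key_required)
      echo "use a scoped key bound at the organization level" ;;
    domain_already_exists)
      echo "send a different match or action" ;;
    *)
      echo "unhandled error code: $1" ;;
  esac
}

# Hypothetical sample body, trimmed to the one field this sketch reads.
body='{"error": {"details": {"error_code": "bundle_on_call"}}}'
next_step "$(printf '%s\n' "$body" | error_code)"  # change the Bundle in claude.ai
```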

#### Example

```bash
curl https://api.anthropic.com/v1/organizations/claude_tag/bundles/$BUNDLE_ID/domains/$DOMAIN_ID \
    -H 'Content-Type: application/json' \
    -H 'anthropic-version: 2026-10-21' \
    -H 'anthropic-beta: experimental-claude-tag-2026-10-21' \
    -H "Authorization: Bearer $ANTHROPIC_API_KEY" \
    -d '{
          "match": {
            "hosts": [
              "example.com",
              "*.example.com"
            ]
          }
        }'
```

##### Response (200)

```json
{
  "id": "apr_01SvpyRQK3nN6eH9uhRA7n1q",
  "action": {
    "type": "allow"
  },
  "bundle_id": "capp_011CZkZjLP1cWxj5EtMmdgbq",
  "created_at": "2026-12-01T17:00:00Z",
  "match": {
    "condition": null,
    "hosts": [
      "example.com"
    ],
    "methods": [
      "GET",
      "HEAD",
      "OPTIONS"
    ],
    "path_patterns": [
      "^/docs(/|$)"
    ],
    "ports": [
      443
    ]
  },
  "read_only": false,
  "type": "bundle_domain",
  "updated_at": "2026-12-01T17:00:00Z"
}
```
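
You can try a `path_patterns` entry locally before sending it. This sketch tests the pattern from the response above against a few hypothetical paths, using the hypothetical helper `path_matches`. It swaps in `grep -E` (POSIX extended regular expressions) for RE2, which should agree for a pattern this simple but not for every pattern. It also assumes the API searches the path for the pattern rather than requiring a full match.

```bash
# Pattern taken from the example response.
pattern='^/docs(/|$)'

# Hypothetical helper: succeed when the path matches the pattern.
# Assumption: grep -E stands in for RE2, with search (not full-match) semantics.
path_matches() {
  printf '%s\n' "$1" | grep -Eq "$pattern"
}

# Hypothetical paths.
for path in /docs /docs/intro /docs-old /api/docs; do
  if path_matches "$path"; then
    echo "match: $path"
  else
    echo "no match: $path"
  fi
done
# match: /docs
# match: /docs/intro
# no match: /docs-old
# no match: /api/docs
```

The `(/|$)` group keeps the pattern from matching sibling paths such as `/docs-old`.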

### Delete Bundle Domain

**DELETE** `/v1/organizations/claude_tag/bundles/{bundle_id}/domains/{domain_id}`

Delete a Bundle Domain. Requests that it allowed or blocked are then decided by whatever else covers them.

#### Path parameters

- `bundle_id: string`

  The Bundle's identifier, starting with `capp_`.

- `domain_id: string`

  The Bundle Domain's identifier, starting with `apr_`.

#### Headers

- `"anthropic-version": optional string`

  The version of the Claude API you want to use.

  Read more about versioning and our version history [here](https://platform.claude.com/docs/en/api/versioning?sdk=http).

- `"anthropic-beta": optional array of AnthropicBeta`

  This endpoint is in beta: requests must send `experimental-claude-tag-2026-10-21` in this header.

  - `string`

  - `"computer-use-2024-10-22"`

  - `"computer-use-2025-01-24"`

  - `"output-128k-2025-02-19"`

  - `"mcp-client-2025-04-04"`

  - `"mcp-client-2025-11-20"`

  - `"dev-full-thinking-2025-05-14"`

  - `"interleaved-thinking-2025-05-14"`

  - `"code-execution-2025-05-22"`

  - `"context-1m-2025-08-07"`

  - `"context-management-2025-06-27"`

  - `"model-context-window-exceeded-2025-08-26"`

  - `"fast-mode-2026-02-01"`

  - `"output-300k-2026-03-24"`

  - `"user-profiles-2026-03-24"`

  - `"user-profiles-2026-08-18"`

  - `"user-profiles-2026-09-04"`

  - `"advisor-tool-2026-03-01"`

  - `"managed-agents-2026-04-01"`

  - `"dreaming-2026-04-21"`

  - `"thinking-token-count-2026-05-13"`

  - `"server-side-fallback-2026-06-01"`

  - `"server-side-fallback-2026-07-01"`

  - `"fallback-credit-2026-06-01"`

  - `"fallback-credit-2026-07-01"`

  - `"agent-memory-2026-07-22"`

  - `"mid-conversation-tool-changes-2026-07-01"`

  - `"compact-2026-01-12"`

  - `"computer-use-2025-11-24"`

  - `"mcp-tunnels-2026-06-22"`

  - `"structured-outputs-2025-11-13"`

  - `"task-budgets-2026-03-13"`

  - `"thinking-display-updates-2026-08-18"`

  - `"mid-conversation-output-config-2026-07-01"`

  - `"thinking-binding-controls-2026-08-01"`

  - `"mid-conversation-system-clear-at-2026-08-21"`

  - `"compact-2026-09-04"`

  - `"inline-tools-2026-09-15"`

  - `"mcp-client-2026-09-15"`

  - `"ce-plugins-2026-09-01"`

  - `"spend-limit-reads-2026-09-26"`

  - `"telemetry-destinations-2026-08-11"`

  - `"webhooks-2026-10-07"`

  - `"admin-user-sign-out-2026-10-08"`

  - `"message-threads-2026-08-12"`

  - `"analytics-usage-cost-2026-08-24"`

  - `"experimental-claude-tag-2026-10-21"`

  - `"admin-ip-allowlist-2026-10-22"`

  - `"ce-claude-code-managed-settings-2026-10-06"`

  - `"ce-connectors-2026-09-16"`

  - `"ce-project-tags-2026-10-09"`

  - `"efs-2026-10-01"`

  - `"google-managed-data-controls-2026-09-01"`

  - `"mcp-client-2026-11-21"`

  - `"platform-efs-attestation-2026-11-05"`

  - `"resumption-2026-10-08"`

  - `"thinking-display-titles-2026-12-01"`

  - `"user-profiles-billing-2026-10-01"`

#### Returns

- `BetaClaudeTagDeletedBundleDomain object`

  Confirms that a Bundle Domain was deleted.

  - `type: "bundle_domain_deleted"`

  - `bundle_domain_id: string`

    The identifier of the deleted Bundle Domain.

#### Errors

Any method can also return the general [HTTP errors](https://platform.claude.com/docs/en/api/errors?sdk=http).

Each code below is the value of `error.details.error_code` in the response body.

- `bundle_attachment_not_supported` (HTTP status 400)

  The Bundle has an attachment this API does not support editing, so the Bundle can be changed only in claude.ai.

- `bundle_on_call` (HTTP status 400)

  The Bundle is managed in claude.ai and cannot be changed through the API.

- `domain_read_only` (HTTP status 400)

  The Bundle Domain is read-only.

- `api_key_scope_missing` (HTTP status 403)

  The API key lacks the scope the request needs: `read:claude_tag` for a read, `write:claude_tag` for a change.

- `claude_tag_writes_not_enabled` (HTTP status 403)

  Changes through the Claude Tag API are not enabled for the organization.

- `compliance_configuration_restricted` (HTTP status 403)

  The organization's compliance configuration does not let Claude Tag store anything new.

- `organization_level_scoped_api_key_required` (HTTP status 403)

  The credential is not a scoped API key that is bound at the organization level.

- `slack_channel_set_up_settings_conflict` (HTTP status 409)

  The request set up the channel, but something else then changed or removed it. None of `settings` was stored.

#### Example

```bash
curl https://api.anthropic.com/v1/organizations/claude_tag/bundles/$BUNDLE_ID/domains/$DOMAIN_ID \
    -X DELETE \
    -H 'anthropic-version: 2026-10-21' \
    -H 'anthropic-beta: experimental-claude-tag-2026-10-21' \
    -H "Authorization: Bearer $ANTHROPIC_API_KEY"
```

##### Response (200)

```json
{
  "bundle_domain_id": "bundle_domain_id",
  "type": "bundle_domain_deleted"
}
```
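
By default, `curl` exits successfully even when the API returns an error such as `domain_read_only`, so a script should check the HTTP status. A minimal sketch follows; the function name `delete_bundle_domain` and its messages are hypothetical, and it assumes `ANTHROPIC_API_KEY` is set.

```bash
# Hypothetical helper. Usage: delete_bundle_domain BUNDLE_ID DOMAIN_ID
# Assumption: ANTHROPIC_API_KEY is set in the environment.
delete_bundle_domain() {
  local response http_status body
  # -w appends the HTTP status code on its own line after the body.
  response=$(curl -sS -X DELETE -w '\n%{http_code}' \
    "https://api.anthropic.com/v1/organizations/claude_tag/bundles/$1/domains/$2" \
    -H 'anthropic-version: 2026-10-21' \
    -H 'anthropic-beta: experimental-claude-tag-2026-10-21' \
    -H "Authorization: Bearer $ANTHROPIC_API_KEY") || return 1

  http_status=$(printf '%s\n' "$response" | tail -n 1)  # last line
  body=$(printf '%s\n' "$response" | sed '$d')          # everything else

  if [ "$http_status" = 200 ]; then
    echo "deleted $2"
  else
    printf 'delete failed (HTTP %s): %s\n' "$http_status" "$body" >&2
    return 1
  fi
}
```

Call it as `delete_bundle_domain "$BUNDLE_ID" "$DOMAIN_ID"`. On failure, the printed body includes any `error_code`.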

## Bundles › Targets

### List Bundle Targets

**GET** `/v1/organizations/claude_tag/bundles/{bundle_id}/targets`

List the Slack channels and Slack workspaces a Bundle is attached to, newest first by `created_at`. Only channels and workspaces the organization owns are listed; an attachment to anything else has no Bundle Target.

#### Path parameters

- `bundle_id: string`

  The Bundle's identifier, starting with `capp_`.

#### Query parameters

- `limit: optional number`

  Number of items to return per page, between 1 and 100. Defaults to 20.

  format: int32, maximum: 100

- `page: optional string`

  Opaque cursor from a previous response's `next_page`.

#### Headers

- `"anthropic-version": optional string`

  The version of the Claude API you want to use.

  Read more about versioning and our version history [here](https://platform.claude.com/docs/en/api/versioning?sdk=http).

- `"anthropic-beta": optional array of AnthropicBeta`

  This endpoint is in beta: requests must send `experimental-claude-tag-2026-10-21` in this header.

  - `string`

  - `"computer-use-2024-10-22"`

  - `"computer-use-2025-01-24"`

  - `"output-128k-2025-02-19"`

  - `"mcp-client-2025-04-04"`

  - `"mcp-client-2025-11-20"`

  - `"dev-full-thinking-2025-05-14"`

  - `"interleaved-thinking-2025-05-14"`

  - `"code-execution-2025-05-22"`

  - `"context-1m-2025-08-07"`

  - `"context-management-2025-06-27"`

  - `"model-context-window-exceeded-2025-08-26"`

  - `"fast-mode-2026-02-01"`

  - `"output-300k-2026-03-24"`

  - `"user-profiles-2026-03-24"`

  - `"user-profiles-2026-08-18"`

  - `"user-profiles-2026-09-04"`

  - `"advisor-tool-2026-03-01"`

  - `"managed-agents-2026-04-01"`

  - `"dreaming-2026-04-21"`

  - `"thinking-token-count-2026-05-13"`

  - `"server-side-fallback-2026-06-01"`

  - `"server-side-fallback-2026-07-01"`

  - `"fallback-credit-2026-06-01"`

  - `"fallback-credit-2026-07-01"`

  - `"agent-memory-2026-07-22"`

  - `"mid-conversation-tool-changes-2026-07-01"`

  - `"compact-2026-01-12"`

  - `"computer-use-2025-11-24"`

  - `"mcp-tunnels-2026-06-22"`

  - `"structured-outputs-2025-11-13"`

  - `"task-budgets-2026-03-13"`

  - `"thinking-display-updates-2026-08-18"`

  - `"mid-conversation-output-config-2026-07-01"`

  - `"thinking-binding-controls-2026-08-01"`

  - `"mid-conversation-system-clear-at-2026-08-21"`

  - `"compact-2026-09-04"`

  - `"inline-tools-2026-09-15"`

  - `"mcp-client-2026-09-15"`

  - `"ce-plugins-2026-09-01"`

  - `"spend-limit-reads-2026-09-26"`

  - `"telemetry-destinations-2026-08-11"`

  - `"webhooks-2026-10-07"`

  - `"admin-user-sign-out-2026-10-08"`

  - `"message-threads-2026-08-12"`

  - `"analytics-usage-cost-2026-08-24"`

  - `"experimental-claude-tag-2026-10-21"`

  - `"admin-ip-allowlist-2026-10-22"`

  - `"ce-claude-code-managed-settings-2026-10-06"`

  - `"ce-connectors-2026-09-16"`

  - `"ce-project-tags-2026-10-09"`

  - `"efs-2026-10-01"`

  - `"google-managed-data-controls-2026-09-01"`

  - `"mcp-client-2026-11-21"`

  - `"platform-efs-attestation-2026-11-05"`

  - `"resumption-2026-10-08"`

  - `"thinking-display-titles-2026-12-01"`

  - `"user-profiles-billing-2026-10-01"`

#### Returns

- `data: array of BetaClaudeTagBundleTarget`

  Bundle Targets on this page, newest first.

  - `BetaClaudeTagSlackChannelBundleTarget object`

    One Bundle attached to one Slack channel. The Bundle can be used in that channel only.

    - `type: "slack_channel"`

    - `id: string`

      The Bundle Target's opaque identifier, starting with `btgt_`. It is unique across Bundle Targets, and the same Bundle and target always produce the same identifier, even after a detach and a new attach.

    - `created_at: string`

      Time the Bundle was attached.

      format: date-time

    - `slack_channel_id: string`

      The identifier of the Slack channel the Bundle is attached to, starting with `slch_`. It is the channel object's `id`, not Slack's `channel_id`.

  - `BetaClaudeTagSlackWorkspaceBundleTarget object`

    One Bundle attached to one Slack workspace. The Bundle can be used in the workspace and in every channel in it.

    - `type: "slack_workspace"`

    - `id: string`

      The Bundle Target's opaque identifier, starting with `btgt_`. It is unique across Bundle Targets, and the same Bundle and target always produce the same identifier, even after a detach and a new attach.

    - `created_at: string`

      Time the Bundle was attached.

      format: date-time

    - `slack_workspace_id: string`

      The identifier of the Slack workspace the Bundle is attached to, starting with `slws_`.

- `next_page: string or null`

  Cursor for the next page. Null on the last page.

#### Errors

Any method can also return the general [HTTP errors](https://platform.claude.com/docs/en/api/errors?sdk=http).

Each code below is the value of `error.details.error_code` in the response body.

- `api_key_scope_missing` (HTTP status 403)

  The API key lacks the scope the request needs: `read:claude_tag` for a read, `write:claude_tag` for a change.

- `claude_tag_writes_not_enabled` (HTTP status 403)

  Changes through the Claude Tag API are not enabled for the organization.

- `compliance_configuration_restricted` (HTTP status 403)

  The organization's compliance configuration does not let Claude Tag store anything new.

- `organization_level_scoped_api_key_required` (HTTP status 403)

  The credential is not a scoped API key that is bound at the organization level.

#### Example

```bash
curl https://api.anthropic.com/v1/organizations/claude_tag/bundles/$BUNDLE_ID/targets \
    -H 'anthropic-version: 2026-10-21' \
    -H 'anthropic-beta: experimental-claude-tag-2026-10-21' \
    -H "Authorization: Bearer $ANTHROPIC_API_KEY"
```

##### Response (200)

```json
{
  "data": [
    {
      "id": "id",
      "created_at": "2019-12-27T18:11:19.117Z",
      "slack_channel_id": "slack_channel_id",
      "type": "slack_channel"
    }
  ],
  "next_page": "next_page"
}
```
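
To read every page, pass each response's `next_page` back as `page` until it is null. This is a minimal sketch; the function name `list_all_targets` is hypothetical. It assumes `ANTHROPIC_API_KEY` is set and that the cursor contains no escaped quotes, since it extracts the value with `sed` rather than a JSON parser.

```bash
# Hypothetical helper. Usage: list_all_targets BUNDLE_ID
# Prints the raw JSON body of each page.
list_all_targets() {
  local bundle_id="$1"
  local page=''
  local body
  while :; do
    # Build the query arguments; send "page" only after the first request.
    set -- --data-urlencode 'limit=100'
    if [ -n "$page" ]; then
      set -- "$@" --data-urlencode "page=$page"
    fi

    # -G sends the data as a GET query string; -f fails on HTTP errors.
    body=$(curl -sSf -G \
      "https://api.anthropic.com/v1/organizations/claude_tag/bundles/$bundle_id/targets" \
      "$@" \
      -H 'anthropic-version: 2026-10-21' \
      -H 'anthropic-beta: experimental-claude-tag-2026-10-21' \
      -H "Authorization: Bearer $ANTHROPIC_API_KEY") || return 1
    printf '%s\n' "$body"

    # Assumption: the cursor has no escaped quotes. A null yields an empty string.
    page=$(printf '%s\n' "$body" |
      sed -n 's/.*"next_page"[[:space:]]*:[[:space:]]*"\([^"]*\)".*/\1/p')
    [ -n "$page" ] || break
  done
}
```

Because the cursor is opaque, the sketch URL-encodes it and sends it back unchanged.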

### Attach Bundle

**POST** `/v1/organizations/claude_tag/bundles/{bundle_id}/targets`

Attach a Bundle to a Slack channel or a Slack workspace. A Bundle attached to a workspace can be used in the workspace and in every channel in it. Attaching a Bundle to a channel or workspace it is already attached to returns the existing Bundle Target. The channel or workspace must already be set up; attaching never sets up a channel. A Bundle cannot be attached to a group direct message, and the request returns 400.

#### Path parameters

- `bundle_id: string`

  The Bundle's identifier, starting with `capp_`.

#### Headers

- `"anthropic-version": optional string`

  The version of the Claude API you want to use.

  Read more about versioning and our version history [here](https://platform.claude.com/docs/en/api/versioning?sdk=http).

- `"anthropic-beta": optional array of AnthropicBeta`

  This endpoint is in beta: requests must send `experimental-claude-tag-2026-10-21` in this header.

  - `string`

  - `"computer-use-2024-10-22"`

  - `"computer-use-2025-01-24"`

  - `"output-128k-2025-02-19"`

  - `"mcp-client-2025-04-04"`

  - `"mcp-client-2025-11-20"`

  - `"dev-full-thinking-2025-05-14"`

  - `"interleaved-thinking-2025-05-14"`

  - `"code-execution-2025-05-22"`

  - `"context-1m-2025-08-07"`

  - `"context-management-2025-06-27"`

  - `"model-context-window-exceeded-2025-08-26"`

  - `"fast-mode-2026-02-01"`

  - `"output-300k-2026-03-24"`

  - `"user-profiles-2026-03-24"`

  - `"user-profiles-2026-08-18"`

  - `"user-profiles-2026-09-04"`

  - `"advisor-tool-2026-03-01"`

  - `"managed-agents-2026-04-01"`

  - `"dreaming-2026-04-21"`

  - `"thinking-token-count-2026-05-13"`

  - `"server-side-fallback-2026-06-01"`

  - `"server-side-fallback-2026-07-01"`

  - `"fallback-credit-2026-06-01"`

  - `"fallback-credit-2026-07-01"`

  - `"agent-memory-2026-07-22"`

  - `"mid-conversation-tool-changes-2026-07-01"`

  - `"compact-2026-01-12"`

  - `"computer-use-2025-11-24"`

  - `"mcp-tunnels-2026-06-22"`

  - `"structured-outputs-2025-11-13"`

  - `"task-budgets-2026-03-13"`

  - `"thinking-display-updates-2026-08-18"`

  - `"mid-conversation-output-config-2026-07-01"`

  - `"thinking-binding-controls-2026-08-01"`

  - `"mid-conversation-system-clear-at-2026-08-21"`

  - `"compact-2026-09-04"`

  - `"inline-tools-2026-09-15"`

  - `"mcp-client-2026-09-15"`

  - `"ce-plugins-2026-09-01"`

  - `"spend-limit-reads-2026-09-26"`

  - `"telemetry-destinations-2026-08-11"`

  - `"webhooks-2026-10-07"`

  - `"admin-user-sign-out-2026-10-08"`

  - `"message-threads-2026-08-12"`

  - `"analytics-usage-cost-2026-08-24"`

  - `"experimental-claude-tag-2026-10-21"`

  - `"admin-ip-allowlist-2026-10-22"`

  - `"ce-claude-code-managed-settings-2026-10-06"`

  - `"ce-connectors-2026-09-16"`

  - `"ce-project-tags-2026-10-09"`

  - `"efs-2026-10-01"`

  - `"google-managed-data-controls-2026-09-01"`

  - `"mcp-client-2026-11-21"`

  - `"platform-efs-attestation-2026-11-05"`

  - `"resumption-2026-10-08"`

  - `"thinking-display-titles-2026-12-01"`

  - `"user-profiles-billing-2026-10-01"`

#### Body parameters

- `target: BetaClaudeTagBundleTargetCreate`

  - `BetaClaudeTagSlackChannelBundleTargetCreate object`

    Attach the Bundle to a Slack channel.

    - `type: "slack_channel"`

    - `slack_channel_id: string`

      The identifier of the Slack channel to attach the Bundle to, starting with `slch_`. It is the channel object's `id`, not Slack's `channel_id`.

      minLength: 8, maxLength: 64

  - `BetaClaudeTagSlackWorkspaceBundleTargetCreate object`

    Attach the Bundle to a Slack workspace.

    - `type: "slack_workspace"`

    - `slack_workspace_id: string`

      The identifier of the Slack workspace to attach the Bundle to, starting with `slws_`.

      minLength: 8, maxLength: 64

#### Returns

- `BetaClaudeTagBundleTarget = BetaClaudeTagSlackChannelBundleTarget or BetaClaudeTagSlackWorkspaceBundleTarget`

  One Bundle attached to one Slack channel or one Slack workspace. More target types may be added.

  - `BetaClaudeTagSlackChannelBundleTarget object`

    One Bundle attached to one Slack channel. The Bundle can be used in that channel only.

    - `type: "slack_channel"`

    - `id: string`

      The Bundle Target's opaque identifier, starting with `btgt_`. It is unique across Bundle Targets, and the same Bundle and target always produce the same identifier, even after a detach and a new attach.

    - `created_at: string`

      Time the Bundle was attached.

      format: date-time

    - `slack_channel_id: string`

      The identifier of the Slack channel the Bundle is attached to, starting with `slch_`. It is the channel object's `id`, not Slack's `channel_id`.

  - `BetaClaudeTagSlackWorkspaceBundleTarget object`

    One Bundle attached to one Slack workspace. The Bundle can be used in the workspace and in every channel in it.

    - `type: "slack_workspace"`

    - `id: string`

      The Bundle Target's opaque identifier, starting with `btgt_`. It is unique across Bundle Targets, and the same Bundle and target always produce the same identifier, even after a detach and a new attach.

    - `created_at: string`

      Time the Bundle was attached.

      format: date-time

    - `slack_workspace_id: string`

      The identifier of the Slack workspace the Bundle is attached to, starting with `slws_`.

#### Errors

Any method can also return the general [HTTP errors](https://platform.claude.com/docs/en/api/errors?sdk=http).

Each code below is the value of `error.details.error_code` in the response body.

- `api_key_scope_missing` (HTTP status 403)

  The API key lacks the scope the request needs: `read:claude_tag` for a read, `write:claude_tag` for a change.

- `claude_tag_writes_not_enabled` (HTTP status 403)

  Changes through the Claude Tag API are not enabled for the organization.

- `compliance_configuration_restricted` (HTTP status 403)

  The organization's compliance configuration does not let Claude Tag store anything new.

- `organization_level_scoped_api_key_required` (HTTP status 403)

  The credential is not a scoped API key that is bound at the organization level.

#### Example

```bash
curl https://api.anthropic.com/v1/organizations/claude_tag/bundles/$BUNDLE_ID/targets \
    -H 'Content-Type: application/json' \
    -H 'anthropic-version: 2026-10-21' \
    -H 'anthropic-beta: experimental-claude-tag-2026-10-21' \
    -H "Authorization: Bearer $ANTHROPIC_API_KEY" \
    -d '{
          "slack_channel_id": "slch_01SvpyRQK3nN6eH9uhRA7n1q",
          "type": "slack_channel"
        }'
```

##### Response (200)

```json
{
  "id": "id",
  "created_at": "2019-12-27T18:11:19.117Z",
  "slack_channel_id": "slack_channel_id",
  "type": "slack_channel"
}
```
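
The request body differs for channels and workspaces. This minimal sketch picks the body from the identifier's prefix (`slch_` or `slws_`). The helpers `target_body` and `attach_bundle` are hypothetical. It assumes the workspace body uses the same flat shape as the channel example above and that `ANTHROPIC_API_KEY` is set.

```bash
# Hypothetical helper: build the request body from the identifier's prefix.
# Assumption: the workspace body is flat, like the channel example.
target_body() {
  case "$1" in
    slch_*) printf '{"type": "slack_channel", "slack_channel_id": "%s"}' "$1" ;;
    slws_*) printf '{"type": "slack_workspace", "slack_workspace_id": "%s"}' "$1" ;;
    *) echo "expected an slch_ or slws_ identifier: $1" >&2; return 1 ;;
  esac
}

# Hypothetical helper. Usage: attach_bundle BUNDLE_ID CHANNEL_OR_WORKSPACE_ID
attach_bundle() {
  local body
  body=$(target_body "$2") || return 1
  # -d makes curl send a POST request.
  curl -sS "https://api.anthropic.com/v1/organizations/claude_tag/bundles/$1/targets" \
    -H 'Content-Type: application/json' \
    -H 'anthropic-version: 2026-10-21' \
    -H 'anthropic-beta: experimental-claude-tag-2026-10-21' \
    -H "Authorization: Bearer $ANTHROPIC_API_KEY" \
    -d "$body"
}
```

Because a repeated attach returns the existing Bundle Target, running `attach_bundle` twice with the same arguments should not create a second one.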

### Get Bundle Target

**GET** `/v1/organizations/claude_tag/bundles/{bundle_id}/targets/{target_id}`

Get one Bundle Target. Returns 404 when `target_id` belongs to another Bundle or the Bundle Target was detached.

#### Path parameters

- `bundle_id: string`

  The Bundle's identifier, starting with `capp_`.

- `target_id: string`

  The Bundle Target's identifier, starting with `btgt_`. Attach Bundle and List Bundle Targets return it. It is never the identifier of the channel or workspace.

#### Headers

- `"anthropic-version": optional string`

  The version of the Claude API you want to use.

  Read more about versioning and our version history [here](https://platform.claude.com/docs/en/api/versioning?sdk=http).

- `"anthropic-beta": optional array of AnthropicBeta`

  This endpoint is in beta: requests must send `experimental-claude-tag-2026-10-21` in this header.

  - `string`

  - `"computer-use-2024-10-22"`

  - `"computer-use-2025-01-24"`

  - `"output-128k-2025-02-19"`

  - `"mcp-client-2025-04-04"`

  - `"mcp-client-2025-11-20"`

  - `"dev-full-thinking-2025-05-14"`

  - `"interleaved-thinking-2025-05-14"`

  - `"code-execution-2025-05-22"`

  - `"context-1m-2025-08-07"`

  - `"context-management-2025-06-27"`

  - `"model-context-window-exceeded-2025-08-26"`

  - `"fast-mode-2026-02-01"`

  - `"output-300k-2026-03-24"`

  - `"user-profiles-2026-03-24"`

  - `"user-profiles-2026-08-18"`

  - `"user-profiles-2026-09-04"`

  - `"advisor-tool-2026-03-01"`

  - `"managed-agents-2026-04-01"`

  - `"dreaming-2026-04-21"`

  - `"thinking-token-count-2026-05-13"`

  - `"server-side-fallback-2026-06-01"`

  - `"server-side-fallback-2026-07-01"`

  - `"fallback-credit-2026-06-01"`

  - `"fallback-credit-2026-07-01"`

  - `"agent-memory-2026-07-22"`

  - `"mid-conversation-tool-changes-2026-07-01"`

  - `"compact-2026-01-12"`

  - `"computer-use-2025-11-24"`

  - `"mcp-tunnels-2026-06-22"`

  - `"structured-outputs-2025-11-13"`

  - `"task-budgets-2026-03-13"`

  - `"thinking-display-updates-2026-08-18"`

  - `"mid-conversation-output-config-2026-07-01"`

  - `"thinking-binding-controls-2026-08-01"`

  - `"mid-conversation-system-clear-at-2026-08-21"`

  - `"compact-2026-09-04"`

  - `"inline-tools-2026-09-15"`

  - `"mcp-client-2026-09-15"`

  - `"ce-plugins-2026-09-01"`

  - `"spend-limit-reads-2026-09-26"`

  - `"telemetry-destinations-2026-08-11"`

  - `"webhooks-2026-10-07"`

  - `"admin-user-sign-out-2026-10-08"`

  - `"message-threads-2026-08-12"`

  - `"analytics-usage-cost-2026-08-24"`

  - `"experimental-claude-tag-2026-10-21"`

  - `"admin-ip-allowlist-2026-10-22"`

  - `"ce-claude-code-managed-settings-2026-10-06"`

  - `"ce-connectors-2026-09-16"`

  - `"ce-project-tags-2026-10-09"`

  - `"efs-2026-10-01"`

  - `"google-managed-data-controls-2026-09-01"`

  - `"mcp-client-2026-11-21"`

  - `"platform-efs-attestation-2026-11-05"`

  - `"resumption-2026-10-08"`

  - `"thinking-display-titles-2026-12-01"`

  - `"user-profiles-billing-2026-10-01"`

#### Returns

- `BetaClaudeTagBundleTarget = BetaClaudeTagSlackChannelBundleTarget or BetaClaudeTagSlackWorkspaceBundleTarget`

  One Bundle attached to one Slack channel or one Slack workspace. More target types may be added.

  - `BetaClaudeTagSlackChannelBundleTarget object`

    One Bundle attached to one Slack channel. The Bundle can be used in that channel only.

    - `type: "slack_channel"`

    - `id: string`

      The Bundle Target's opaque identifier, starting with `btgt_`. It is unique across Bundle Targets, and the same Bundle and target always produce the same identifier, even after a detach and a new attach.

    - `created_at: string`

      Time the Bundle was attached.

      format: date-time

    - `slack_channel_id: string`

      The identifier of the Slack channel the Bundle is attached to, starting with `slch_`. It is the channel object's `id`, not Slack's `channel_id`.

  - `BetaClaudeTagSlackWorkspaceBundleTarget object`

    One Bundle attached to one Slack workspace. The Bundle can be used in the workspace and in every channel in it.

    - `type: "slack_workspace"`

    - `id: string`

      The Bundle Target's opaque identifier, starting with `btgt_`. It is unique across Bundle Targets, and the same Bundle and target always produce the same identifier, even after a detach and a new attach.

    - `created_at: string`

      Time the Bundle was attached.

      format: date-time

    - `slack_workspace_id: string`

      The identifier of the Slack workspace the Bundle is attached to, starting with `slws_`.
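
Because the set of target types can grow, a client should branch on `type` and tolerate values it does not recognize. A minimal sketch follows; the helpers `json_field` and `describe_target` and the trimmed sample body are hypothetical, and the `sed` extraction assumes a flat object with simple string values.

```bash
# Hypothetical helper: print the string value of key $1 from JSON on stdin.
# Assumption: a flat object whose values contain no escaped quotes.
json_field() {
  sed -n "s/.*\"$1\"[[:space:]]*:[[:space:]]*\"\([^\"]*\)\".*/\1/p"
}

# Hypothetical helper: summarize one Bundle Target passed as a JSON string.
describe_target() {
  local target_type
  target_type=$(printf '%s\n' "$1" | json_field type)
  case "$target_type" in
    slack_channel)
      echo "channel $(printf '%s\n' "$1" | json_field slack_channel_id)" ;;
    slack_workspace)
      echo "workspace $(printf '%s\n' "$1" | json_field slack_workspace_id)" ;;
    *)
      # Report an unrecognized type instead of failing.
      echo "unknown target type: $target_type" ;;
  esac
}

# Hypothetical sample, trimmed to the fields this sketch reads.
describe_target '{"slack_channel_id": "slch_01SvpyRQK3nN6eH9uhRA7n1q", "type": "slack_channel"}'
# channel slch_01SvpyRQK3nN6eH9uhRA7n1q
```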

#### Errors

Any method can also return the general [HTTP errors](https://platform.claude.com/docs/en/api/errors?sdk=http).

Each code below is the value of `error.details.error_code` in the response body.

- `api_key_scope_missing` (HTTP status 403)

  The API key lacks the scope the request needs: `read:claude_tag` for a read, `write:claude_tag` for a change.

- `claude_tag_writes_not_enabled` (HTTP status 403)

  Changes through the Claude Tag API are not enabled for the organization.

- `compliance_configuration_restricted` (HTTP status 403)

  The organization's compliance configuration does not let Claude Tag store anything new.

- `organization_level_scoped_api_key_required` (HTTP status 403)

  The credential is not a scoped API key that is bound at the organization level.

#### Example

```bash
curl https://api.anthropic.com/v1/organizations/claude_tag/bundles/$BUNDLE_ID/targets/$TARGET_ID \
    -H 'anthropic-version: 2026-10-21' \
    -H 'anthropic-beta: experimental-claude-tag-2026-10-21' \
    -H "Authorization: Bearer $ANTHROPIC_API_KEY"
```

##### Response (200)

```json
{
  "id": "id",
  "created_at": "2019-12-27T18:11:19.117Z",
  "slack_channel_id": "slack_channel_id",
  "type": "slack_channel"
}
```
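
The 404 behavior makes this endpoint usable as an attachment check. This is a minimal sketch; the function name `target_status` and its output labels are hypothetical, and it assumes `ANTHROPIC_API_KEY` is set.

```bash
# Hypothetical helper. Usage: target_status BUNDLE_ID TARGET_ID
# Assumption: ANTHROPIC_API_KEY is set in the environment.
target_status() {
  local http_status
  # Discard the body and keep only the HTTP status code.
  http_status=$(curl -sS -o /dev/null -w '%{http_code}' \
    "https://api.anthropic.com/v1/organizations/claude_tag/bundles/$1/targets/$2" \
    -H 'anthropic-version: 2026-10-21' \
    -H 'anthropic-beta: experimental-claude-tag-2026-10-21' \
    -H "Authorization: Bearer $ANTHROPIC_API_KEY") || return 1

  case "$http_status" in
    200) echo "attached" ;;
    404) echo "not found" ;;  # detached, or the target of another Bundle
    *) echo "unexpected HTTP status: $http_status" >&2; return 1 ;;
  esac
}
```

The sketch prints `not found` rather than `detached` because the status code alone does not separate the two 404 cases.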

### Detach Bundle

**DELETE** `/v1/organizations/claude_tag/bundles/{bundle_id}/targets/{target_id}`

Detach a Bundle from a Slack channel or a Slack workspace. Detaching a Bundle Target that is already detached returns 404.

#### Path parameters

- `bundle_id: string`

  The Bundle's identifier, starting with `capp_`.

- `target_id: string`

  The Bundle Target's identifier, starting with `btgt_`. Attach Bundle and List Bundle Targets return it. It is never the identifier of the channel or workspace.

#### Headers

- `"anthropic-version": optional string`

  The version of the Claude API you want to use.

  Read more about versioning and our version history [here](https://platform.claude.com/docs/en/api/versioning?sdk=http).

- `"anthropic-beta": optional array of AnthropicBeta`

  This endpoint is in beta: requests must send `experimental-claude-tag-2026-10-21` in this header.

  - `string`

  - `"computer-use-2024-10-22"`

  - `"computer-use-2025-01-24"`

  - `"output-128k-2025-02-19"`

  - `"mcp-client-2025-04-04"`

  - `"mcp-client-2025-11-20"`

  - `"dev-full-thinking-2025-05-14"`

  - `"interleaved-thinking-2025-05-14"`

  - `"code-execution-2025-05-22"`

  - `"context-1m-2025-08-07"`

  - `"context-management-2025-06-27"`

  - `"model-context-window-exceeded-2025-08-26"`

  - `"fast-mode-2026-02-01"`

  - `"output-300k-2026-03-24"`

  - `"user-profiles-2026-03-24"`

  - `"user-profiles-2026-08-18"`

  - `"user-profiles-2026-09-04"`

  - `"advisor-tool-2026-03-01"`

  - `"managed-agents-2026-04-01"`

  - `"dreaming-2026-04-21"`

  - `"thinking-token-count-2026-05-13"`

  - `"server-side-fallback-2026-06-01"`

  - `"server-side-fallback-2026-07-01"`

  - `"fallback-credit-2026-06-01"`

  - `"fallback-credit-2026-07-01"`

  - `"agent-memory-2026-07-22"`

  - `"mid-conversation-tool-changes-2026-07-01"`

  - `"compact-2026-01-12"`

  - `"computer-use-2025-11-24"`

  - `"mcp-tunnels-2026-06-22"`

  - `"structured-outputs-2025-11-13"`

  - `"task-budgets-2026-03-13"`

  - `"thinking-display-updates-2026-08-18"`

  - `"mid-conversation-output-config-2026-07-01"`

  - `"thinking-binding-controls-2026-08-01"`

  - `"mid-conversation-system-clear-at-2026-08-21"`

  - `"compact-2026-09-04"`

  - `"inline-tools-2026-09-15"`

  - `"mcp-client-2026-09-15"`

  - `"ce-plugins-2026-09-01"`

  - `"spend-limit-reads-2026-09-26"`

  - `"telemetry-destinations-2026-08-11"`

  - `"webhooks-2026-10-07"`

  - `"admin-user-sign-out-2026-10-08"`

  - `"message-threads-2026-08-12"`

  - `"analytics-usage-cost-2026-08-24"`

  - `"experimental-claude-tag-2026-10-21"`

  - `"admin-ip-allowlist-2026-10-22"`

  - `"ce-claude-code-managed-settings-2026-10-06"`

  - `"ce-connectors-2026-09-16"`

  - `"ce-project-tags-2026-10-09"`

  - `"efs-2026-10-01"`

  - `"google-managed-data-controls-2026-09-01"`

  - `"mcp-client-2026-11-21"`

  - `"platform-efs-attestation-2026-11-05"`

  - `"resumption-2026-10-08"`

  - `"thinking-display-titles-2026-12-01"`

  - `"user-profiles-billing-2026-10-01"`

#### Returns

- `BetaClaudeTagDeletedBundleTarget object`

  Confirms that a Bundle was detached.

  - `type: "bundle_target_deleted"`

  - `bundle_target_id: string`

    The identifier of the detached Bundle Target.

  - `id: string`

    **Deprecated**: Use `bundle_target_id` instead, which always has the same value.

    The identifier of the detached Bundle Target.

#### Errors

Any method can also return the general [HTTP errors](https://platform.claude.com/docs/en/api/errors?sdk=http).

Each code below is the value of `error.details.error_code` in the response body.

- `api_key_scope_missing` (HTTP status 403)

  The API key lacks the scope the request needs: `read:claude_tag` for a read, `write:claude_tag` for a change.

- `claude_tag_writes_not_enabled` (HTTP status 403)

  Changes through the Claude Tag API are not enabled for the organization.

- `compliance_configuration_restricted` (HTTP status 403)

  The organization's compliance configuration does not let Claude Tag store anything new.

- `organization_level_scoped_api_key_required` (HTTP status 403)

  The credential is not a scoped API key that is bound at the organization level.

#### Example

```bash
curl https://api.anthropic.com/v1/organizations/claude_tag/bundles/$BUNDLE_ID/targets/$TARGET_ID \
    -X DELETE \
    -H 'anthropic-version: 2026-10-21' \
    -H 'anthropic-beta: experimental-claude-tag-2026-10-21' \
    -H "Authorization: Bearer $ANTHROPIC_API_KEY"
```

##### Response (200)

```json
{
  "id": "id",
  "bundle_target_id": "bundle_target_id",
  "type": "bundle_target_deleted"
}
```
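
A script that may run more than once can treat the 404 from a repeated detach as success. A minimal sketch follows; the function name `ensure_detached` and its messages are hypothetical. It assumes `ANTHROPIC_API_KEY` is set and that both identifiers are correct, since a wrong identifier could also return 404.

```bash
# Hypothetical helper. Usage: ensure_detached BUNDLE_ID TARGET_ID
ensure_detached() {
  local http_status
  # Discard the body and keep only the HTTP status code.
  http_status=$(curl -sS -X DELETE -o /dev/null -w '%{http_code}' \
    "https://api.anthropic.com/v1/organizations/claude_tag/bundles/$1/targets/$2" \
    -H 'anthropic-version: 2026-10-21' \
    -H 'anthropic-beta: experimental-claude-tag-2026-10-21' \
    -H "Authorization: Bearer $ANTHROPIC_API_KEY") || return 1

  case "$http_status" in
    200) echo "detached $2" ;;
    # Assumption: the identifiers are correct, so 404 means already detached.
    404) echo "already detached $2" ;;
    *) echo "detach failed (HTTP $http_status)" >&2; return 1 ;;
  esac
}
```

Pass the `btgt_` identifier as the second argument, not the channel or workspace identifier.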