---
title: Cancel a Dream
url: https://platform.claude.com/docs/en/api/beta/dreams/cancel
---

# Cancel a Dream

**POST** `/v1/dreams/{dream_id}/cancel`

Stop a `pending` or `running` dream.

A successful response shows `status` as `canceled`, unless the dream reached `completed` or `failed` before the cancel took effect. `usage` can keep changing after the response. Canceling a dream that is already `canceled` returns it unchanged. Canceling a dream that is already `completed` or `failed` returns a 400 error.
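
These outcomes can be sketched as a small decision table over the HTTP code and the returned `status`. The function name `describe_cancel_result` and its messages are hypothetical. The sketch assumes that a successful response is HTTP 200 and that a 400 means the dream had already finished, although a 400 could have other causes.

```bash
# Hypothetical helper: interpret the result of a cancel request.
# $1 = HTTP status code, $2 = the dream's status field (empty for error responses).
describe_cancel_result() {
  case "$1:$2" in
    200:canceled)
      # Either this request stopped the dream or it was already canceled.
      echo "canceled"
      ;;
    200:completed | 200:failed)
      # The dream reached a final status before the cancel took effect.
      echo "finished first: $2"
      ;;
    400:*)
      # Assumption: the 400 is the "already completed or failed" case.
      echo "rejected: dream already completed or failed"
      return 1
      ;;
    *)
      echo "unexpected: HTTP $1, status '$2'"
      return 2
      ;;
  esac
}

describe_cancel_result 200 completed  # prints "finished first: completed"
```

A successful HTTP code alone doesn't prove that the dream was stopped, so the sketch checks `status` as well.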

See the [Dreams guide](https://platform.claude.com/docs/en/managed-agents/dreams?sdk=http#cancel-a-dream) to learn more about canceling dreams.

## Path parameters

- `dream_id: string`

  The ID of the dream to cancel (`drm_...`).

## Headers

- `"anthropic-version": optional string`

  The version of the Claude API you want to use.

  See the [versioning documentation](https://platform.claude.com/docs/en/api/versioning?sdk=http) for how versioning works and for the version history.

- `"anthropic-beta": optional array of AnthropicBeta`

  This endpoint is in beta: although the header's type is marked optional, requests to this endpoint must send `dreaming-2026-04-21` in it.

  - `string`

  - `"computer-use-2024-10-22"`

  - `"computer-use-2025-01-24"`

  - `"output-128k-2025-02-19"`

  - `"mcp-client-2025-04-04"`

  - `"mcp-client-2025-11-20"`

  - `"dev-full-thinking-2025-05-14"`

  - `"interleaved-thinking-2025-05-14"`

  - `"code-execution-2025-05-22"`

  - `"context-1m-2025-08-07"`

  - `"context-management-2025-06-27"`

  - `"model-context-window-exceeded-2025-08-26"`

  - `"fast-mode-2026-02-01"`

  - `"output-300k-2026-03-24"`

  - `"user-profiles-2026-03-24"`

  - `"user-profiles-2026-08-18"`

  - `"user-profiles-2026-09-04"`

  - `"advisor-tool-2026-03-01"`

  - `"managed-agents-2026-04-01"`

  - `"dreaming-2026-04-21"`

  - `"thinking-token-count-2026-05-13"`

  - `"server-side-fallback-2026-06-01"`

  - `"server-side-fallback-2026-07-01"`

  - `"fallback-credit-2026-06-01"`

  - `"fallback-credit-2026-07-01"`

  - `"agent-memory-2026-07-22"`

  - `"mid-conversation-tool-changes-2026-07-01"`

  - `"compact-2026-01-12"`

  - `"computer-use-2025-11-24"`

  - `"mcp-tunnels-2026-06-22"`

  - `"structured-outputs-2025-11-13"`

  - `"task-budgets-2026-03-13"`

  - `"thinking-display-updates-2026-08-18"`

  - `"mid-conversation-output-config-2026-07-01"`

  - `"thinking-binding-controls-2026-08-01"`

  - `"mid-conversation-system-clear-at-2026-08-21"`

  - `"compact-2026-09-04"`

  - `"inline-tools-2026-09-15"`

  - `"mcp-client-2026-09-15"`

  - `"ce-plugins-2026-09-01"`

  - `"spend-limit-reads-2026-09-26"`

  - `"telemetry-destinations-2026-08-11"`

  - `"webhooks-2026-10-07"`

  - `"admin-user-sign-out-2026-10-08"`

  - `"message-threads-2026-08-12"`

  - `"analytics-usage-cost-2026-08-24"`

  - `"experimental-claude-tag-2026-10-21"`

  - `"admin-ip-allowlist-2026-10-22"`

  - `"ce-claude-code-managed-settings-2026-10-06"`

  - `"ce-connectors-2026-09-16"`

  - `"ce-project-tags-2026-10-09"`

  - `"efs-2026-10-01"`

  - `"google-managed-data-controls-2026-09-01"`

  - `"mcp-client-2026-11-21"`

  - `"platform-efs-attestation-2026-11-05"`

  - `"resumption-2026-10-08"`

  - `"thinking-display-titles-2026-12-01"`

  - `"user-profiles-billing-2026-10-01"`

- `"anthropic-workspace-id": optional string`

  Optional header to select the Workspace for this request. The value is a Workspace ID (for example, `wrkspc_011CZkZaBF1tNoB5wlCeusgy`).

  Only needed for credentials that can act on more than one Workspace. A credential that belongs to a specific Workspace may omit it; if sent, it must match that Workspace.
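
A minimal sketch of how these headers might be assembled: the required beta value is always sent, and the Workspace header is sent only when one is configured. The function `dream_headers` is a hypothetical name, and several beta values go in one comma-separated header.

```bash
# Hypothetical helper: print one request header per line.
# Any arguments are extra beta values to send alongside the required one.
dream_headers() {
  local betas extra
  betas='dreaming-2026-04-21'   # required by this endpoint
  for extra in "$@"; do
    betas="$betas,$extra"       # values are comma-separated
  done

  printf 'anthropic-version: %s\n' '2026-10-21'
  printf 'anthropic-beta: %s\n' "$betas"

  # Leave ANTHROPIC_WORKSPACE_ID unset for a
  # credential that belongs to a single Workspace.
  if [ -n "${ANTHROPIC_WORKSPACE_ID:-}" ]; then
    printf 'anthropic-workspace-id: %s\n' "$ANTHROPIC_WORKSPACE_ID"
  fi
}
```

For example, run `dream_headers > headers.txt` and pass the file to curl with `-H @headers.txt` (curl 7.55.0 or later).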

## Returns

- `BetaDream object`

  An asynchronous job that reads a memory store and past sessions, then writes a reorganized version of that memory store.

  By default the dream writes its result to a new memory store and doesn't change the input memory store. With `output_behavior` set to `update_existing`, it writes its result into the input memory store instead.

  The Dreams API is in research preview: the request and response shapes are volatile and may change without the deprecation period that applies to stable endpoints.

  See the [Dreams guide](https://platform.claude.com/docs/en/managed-agents/dreams?sdk=http#how-it-works) for what a dream reads and produces.

  - `type: "dream"`

  - `id: string`

    The unique ID of the dream (`drm_...`).

  - `archived_at: string or null`

    When the dream was archived, in RFC 3339 format, or `null` if it hasn't been archived.

    format: date-time

  - `created_at: string`

    When the dream was created, in RFC 3339 format.

    Lists of dreams are sorted by this time, newest first.

    format: date-time

  - `ended_at: string or null`

    When the dream reached `completed`, `failed`, or `canceled`, in RFC 3339 format, or `null` if it is still `pending` or `running`.

    format: date-time

  - `error: BetaDreamErrorObject or null`

    Why the dream failed, or `null` if `status` isn't `failed`.

    - `type: string`

      A code for why the dream failed, such as `timeout` or `internal_error`.

      The [Dreams guide](https://platform.claude.com/docs/en/managed-agents/dreams?sdk=http#errors) lists common error codes and when they occur.

    - `message: string`

      A human-readable explanation of why the dream failed.

  - `inputs: array of BetaDreamInput`

    The sources that the dream reads, as given in the request that created it.

    - `BetaDreamMemoryStoreInput object`

      The memory store that a dream reads, given as an entry in `inputs`.

      With `output_behavior` set to `update_existing`, the dream writes its result into this memory store. Otherwise the dream doesn't change it.

      - `type: "memory_store"`

      - `memory_store_id: string`

        The ID of the memory store for the dream to read (`memstore_...`).

        The memory store must be in the same workspace as the dream and must not be archived.

        minLength: 1

    - `BetaDreamSessionsInput object`

      The sessions that a dream reads, given as an entry in `inputs`.

      - `type: "sessions"`

      - `session_ids: array of string`

        The IDs of the sessions whose transcripts the dream reads (`sesn_...`).

        The list holds 1 to 100 IDs, with no duplicates. Each session must be in the same workspace as the dream. Responses list the IDs in sorted order.

  - `instructions: string or null`

    The guidance given when the dream was created, or `null` if none was given.

  - `model: BetaDreamModelConfig`

    The model that runs the dream, as given in the request that created it.

    The dream uses this model for all of its work. The response always gives the model as an object, even if the request gave only a model ID.

    - `id: string`

      The ID of the model that runs the dream, as given in the request that created it.

      minLength: 1, maxLength: 256

    - `speed: optional "standard" or "fast"`

      How fast the model generates output for the dream. The type lists both values, but for a dream this is always `standard`.

      - `"standard"`

      - `"fast"`

  - `output_behavior: BetaOutputBehavior`

    Where the dream writes its result, as set in the request that created the dream. If that request left out `output_behavior`, the dream uses the `create_new` behavior.

    - `BetaOutputBehaviorCreateNew object`

      Write the result to a new memory store that starts as a copy of the input memory store. This is the default.

      The new memory store is in the same workspace as the dream. The dream doesn't change the input memory store.

      - `type: "create_new"`

    - `BetaOutputBehaviorUpdateExisting object`

      Write the result into the input memory store instead of a new memory store.

      The credential must be allowed to write memory stores, or the request that creates the dream returns a 403 error. That request returns a 409 error while another `update_existing` dream on the same memory store hasn't fully stopped.

      - `type: "update_existing"`

      - `memory_store_id: string`

        The ID of the memory store for the dream to write its result to (`memstore_...`). It must be the memory store in the `memory_store` entry of `inputs`.

        minLength: 1

  - `outputs: array of BetaDreamOutput`

    The memory store that holds the dream's result, as a one-item array. Until the dream records that memory store, the array is empty.

    The array is empty while the dream is `pending` and for a short time after it starts `running`. It can stay empty if the dream fails or is canceled before then. The memory store holds the complete result only once `status` is `completed`.

    See the [Dreams guide](https://platform.claude.com/docs/en/managed-agents/dreams?sdk=http#use-the-output) for how to review and use the result.

    - `type: "memory_store"`

    - `memory_store_id: string`

      The ID of the memory store that the dream writes its result to (`memstore_...`).

      With `output_behavior` set to `create_new`, this is a new memory store. With `update_existing`, it is the input memory store.

  - `session_id: string or null`

    The ID of the session that runs the dream (`sesn_...`), or `null` if that session hasn't started.

    Stream that session's events to follow what the dream reads and writes.

    See the [Dreams guide](https://platform.claude.com/docs/en/managed-agents/dreams?sdk=http#watch-the-pipeline-run) for how to watch a running dream.

  - `status: BetaDreamStatus`

    Where a dream is in its lifecycle.

    `completed`, `failed`, and `canceled` are final: once a dream has one of these statuses, its status doesn't change again.

    See the [Dreams guide](https://platform.claude.com/docs/en/managed-agents/dreams?sdk=http#lifecycle) for what each status means.

    - `"pending"`

      The dream is waiting to start and hasn't read its inputs yet.

      `outputs` is empty and every `usage` count is zero.

    - `"running"`

      The dream is reading its inputs and writing its result.

      `usage` updates while the dream has this status.

    - `"completed"`

      The dream finished and its output memory store holds the complete result.

    - `"failed"`

      The dream stopped with an error, which `error` describes.

      If `outputs` references a memory store, that memory store keeps what the dream wrote before it stopped.

    - `"canceled"`

      A cancel request stopped the dream before it reached `completed` or `failed`.

      If `outputs` references a memory store, that memory store keeps what the dream wrote. `usage` can keep changing after the cancel.

  - `usage: BetaDreamUsage`

    The dream's token counts, which stop changing once its `status` is `completed` or `failed`. After a cancel, they can keep changing.

    - `cache_creation_input_tokens: number`

      The dream's input tokens that were written to the prompt cache, for both the 5-minute and 1-hour cache durations.

      format: int32

    - `cache_read_input_tokens: number`

      The dream's input tokens that were read from the prompt cache.

      format: int32

    - `input_tokens: number`

      The dream's input tokens that weren't read from or written to the prompt cache.

      format: int32

    - `output_tokens: number`

      The tokens that the model generated for the dream.

      format: int32
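
After a cancel, `status`, `outputs`, `output_behavior`, and `usage` together describe what the dream left behind. The following is a sketch of reading them, assuming `jq` is installed; `summarize_dream` and its output labels are hypothetical. The input total adds the three input counts because, as defined above, `input_tokens` excludes tokens read from or written to the cache.

```bash
# Hypothetical helper: read a BetaDream object on stdin and print one summary line.
# Assumes jq is installed.
summarize_dream() {
  jq -r '
    # outputs may be empty if the dream stopped before recording a store.
    (.outputs[0].memory_store_id // "none") as $store
    # Only a completed dream has a complete result.
    | (if .status == "completed" then "complete"
       elif $store == "none" then "none"
       else "incomplete" end) as $contents
    # With update_existing, the output store is the input store.
    | (.output_behavior.type == "update_existing") as $in_place
    # Uncached input plus cache writes plus cache reads.
    | (.usage | .input_tokens + .cache_creation_input_tokens + .cache_read_input_tokens) as $input
    | "status=\(.status) store=\($store) contents=\($contents) in_place=\($in_place) input_tokens=\($input) output_tokens=\(.usage.output_tokens)"
  '
}
```

Pipe a response body into `summarize_dream`. A line with `contents=incomplete` and `in_place=true` deserves a review, because the input memory store keeps whatever the dream wrote before it stopped. For a `canceled` dream, treat the token counts as a snapshot rather than a final total.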

## Example

```bash
# Set DREAM_ID (drm_...) and ANTHROPIC_API_KEY first. The request has no body.
curl "https://api.anthropic.com/v1/dreams/$DREAM_ID/cancel" \
    -X POST \
    -H 'Content-Length: 0' \
    -H 'anthropic-version: 2026-10-21' \
    -H 'anthropic-beta: dreaming-2026-04-21' \
    -H "Authorization: Bearer $ANTHROPIC_API_KEY"
```

### Response (200)

```json
{
  "id": "id",
  "archived_at": "2019-12-27T18:11:19.117Z",
  "created_at": "2019-12-27T18:11:19.117Z",
  "ended_at": "2019-12-27T18:11:19.117Z",
  "error": {
    "message": "message",
    "type": "type"
  },
  "inputs": [
    {
      "memory_store_id": "x",
      "type": "memory_store"
    }
  ],
  "instructions": "instructions",
  "model": {
    "id": "x",
    "speed": "standard"
  },
  "output_behavior": {
    "type": "create_new"
  },
  "outputs": [
    {
      "memory_store_id": "memory_store_id",
      "type": "memory_store"
    }
  ],
  "session_id": "session_id",
  "status": "pending",
  "type": "dream",
  "usage": {
    "cache_creation_input_tokens": 0,
    "cache_read_input_tokens": 0,
    "input_tokens": 0,
    "output_tokens": 0
  }
}
```
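
By default, curl exits successfully even when the server returns a 400, so a script has to check the HTTP code itself. One possible wrapper around the same request follows, assuming `jq` is installed; `cancel_dream` and its exit codes are hypothetical.

```bash
# Hypothetical wrapper: cancel a dream and print its resulting status.
# $1 = dream ID. Assumes jq is installed and ANTHROPIC_API_KEY is set.
# Returns 1 for a non-200 response and 2 if the request could not be sent.
cancel_dream() {
  local response http_code body

  # -w appends the HTTP code on its own line after the response body.
  response=$(curl -sS -w '\n%{http_code}' \
      "https://api.anthropic.com/v1/dreams/$1/cancel" \
      -X POST \
      -H 'Content-Length: 0' \
      -H 'anthropic-version: 2026-10-21' \
      -H 'anthropic-beta: dreaming-2026-04-21' \
      -H "Authorization: Bearer $ANTHROPIC_API_KEY") || return 2

  http_code=$(printf '%s\n' "$response" | tail -n 1)  # last line
  body=$(printf '%s\n' "$response" | sed '$d')        # everything before it

  if [ "$http_code" != 200 ]; then
    printf 'HTTP %s: %s\n' "$http_code" "$body" >&2
    return 1
  fi

  printf '%s\n' "$body" | jq -r '.status'
}
```

For example, `status=$(cancel_dream "$DREAM_ID")` captures the status on success and sends the error body to stderr otherwise.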

## Example (Claude Platform on AWS)

```bash
# Signs the request with AWS Signature Version 4 (--aws-sigv4 needs curl 7.75.0 or later).
curl "https://aws-external-anthropic.$AWS_REGION.api.aws/v1/dreams/$DREAM_ID/cancel" \
    -X POST \
    -H 'anthropic-version: 2026-10-21' \
    -H 'anthropic-beta: dreaming-2026-04-21' \
    --aws-sigv4 "aws:amz:$AWS_REGION:aws-external-anthropic" \
    --user "$AWS_ACCESS_KEY_ID:$AWS_SECRET_ACCESS_KEY" \
    -H "x-amz-security-token: $AWS_SESSION_TOKEN" \
    -H "anthropic-workspace-id: $ANTHROPIC_AWS_WORKSPACE_ID"
```
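
AWS session tokens exist only for temporary credentials. As a sketch, the `x-amz-security-token` header can be added only when a token is present. The function `cancel_dream_aws` is hypothetical, and it is an assumption that this endpoint accepts long-term access keys without a session token.

```bash
# Hypothetical helper: the same request, with an optional session token.
# $1 = dream ID. Uses the same environment variables as the example above.
cancel_dream_aws() {
  local dream_id="$1"

  # Reuse the positional parameters as a list of extra curl arguments.
  set --
  if [ -n "${AWS_SESSION_TOKEN:-}" ]; then
    set -- -H "x-amz-security-token: $AWS_SESSION_TOKEN"
  fi
  # Assumption: omitting the header works for long-term access keys.

  curl "https://aws-external-anthropic.$AWS_REGION.api.aws/v1/dreams/$dream_id/cancel" \
      -X POST \
      -H 'anthropic-version: 2026-10-21' \
      -H 'anthropic-beta: dreaming-2026-04-21' \
      --aws-sigv4 "aws:amz:$AWS_REGION:aws-external-anthropic" \
      --user "$AWS_ACCESS_KEY_ID:$AWS_SECRET_ACCESS_KEY" \
      -H "anthropic-workspace-id: $ANTHROPIC_AWS_WORKSPACE_ID" \
      "$@"
}
```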

## Example (Google Cloud, Anthropic managed)

```bash
# Authenticates with an access token from Application Default Credentials.
curl "https://claude.googleapis.com/v1/projects/$ANTHROPIC_GOOGLE_CLOUD_PROJECT/locations/global/workspaces/$ANTHROPIC_GOOGLE_CLOUD_WORKSPACE_ID/invoke/v1/dreams/$DREAM_ID/cancel" \
    -X POST \
    -H 'Content-Length: 0' \
    -H 'anthropic-version: 2026-10-21' \
    -H 'anthropic-beta: dreaming-2026-04-21' \
    -H "Authorization: Bearer $(gcloud auth application-default print-access-token)"
```
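
If `gcloud` fails inside the inline substitution, curl still sends the request with an empty bearer token. A minimal sketch that fetches the token first and stops on failure, where `cancel_dream_gcp` is a hypothetical name:

```bash
# Hypothetical helper: the same request, sent only if a token was obtained.
# $1 = dream ID. Uses the same environment variables as the example above.
cancel_dream_gcp() {
  local token base

  # Stop before calling the API if gcloud can't produce a token.
  token=$(gcloud auth application-default print-access-token) || return 1

  base="https://claude.googleapis.com/v1/projects/$ANTHROPIC_GOOGLE_CLOUD_PROJECT"
  base="$base/locations/global/workspaces/$ANTHROPIC_GOOGLE_CLOUD_WORKSPACE_ID/invoke"

  curl "$base/v1/dreams/$1/cancel" \
      -X POST \
      -H 'Content-Length: 0' \
      -H 'anthropic-version: 2026-10-21' \
      -H 'anthropic-beta: dreaming-2026-04-21' \
      -H "Authorization: Bearer $token"
}
```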