---
title: Cancel a Message Batch
url: https://platform.claude.com/docs/en/api/beta/messages/batches/cancel
---

# Cancel a Message Batch

**POST** `/v1/messages/batches/{message_batch_id}/cancel`

You can cancel a batch at any time before processing ends. Once cancellation is initiated, the batch enters the `canceling` state, during which the system may complete any in-progress, non-interruptible requests before finalizing cancellation.

The number of canceled requests is reported in `request_counts` once processing ends. To determine which requests were canceled, check the individual results within the batch. If all remaining requests were non-interruptible, cancellation may not cancel any requests.
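
Because cancellation is not immediate, a caller usually has to wait for the batch to leave the `canceling` state. The following is a minimal sketch of that flow, assuming the batch can be retrieved with `GET /v1/messages/batches/{message_batch_id}` (an endpoint not described on this page). The helper names and the `POLL_SECONDS` variable are hypothetical, and `sed` stands in for a real JSON parser.

```bash
API_BASE="https://api.anthropic.com/v1/messages/batches"

# Hypothetical helper: send a request with the version and auth headers.
api() {
  curl -sS "$@" \
    -H 'anthropic-version: 2026-10-21' \
    -H "Authorization: Bearer $ANTHROPIC_API_KEY"
}

# Hypothetical helper: print processing_status from a batch object on stdin.
status_of() {
  sed -n 's/.*"processing_status": *"\([a-z_]*\)".*/\1/p'
}

# Hypothetical helper: cancel batch $1, then poll until processing stops.
cancel_and_wait() {
  status=$(api "$API_BASE/$1/cancel" -X POST -H 'Content-Length: 0' | status_of)
  while [ "$status" = "canceling" ] || [ "$status" = "in_progress" ]; do
    sleep "${POLL_SECONDS:-30}"
    # Assumption: GET on the batch path returns the same batch object.
    status=$(api "$API_BASE/$1" | status_of)
  done
  echo "$status"
  # An error response has no processing_status, so this returns nonzero.
  [ "$status" = "ended" ]
}
```

Call it as `cancel_and_wait "$MESSAGE_BATCH_ID"`; a zero exit status means the batch reached `ended`.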

Learn more about the Message Batches API in our [user guide](https://platform.claude.com/docs/en/build-with-claude/batch-processing?sdk=http).

## Path parameters

- `message_batch_id: string`

  ID of the Message Batch.

## Headers

- `"anthropic-version": optional string`

  The version of the Claude API you want to use.

  Read more about [versioning and our version history](https://platform.claude.com/docs/en/api/versioning?sdk=http).

- `"anthropic-beta": optional array of AnthropicBeta`

  Optional header to specify the beta version(s) you want to use.

  - `string`

  - `"computer-use-2024-10-22"`

  - `"computer-use-2025-01-24"`

  - `"output-128k-2025-02-19"`

  - `"mcp-client-2025-04-04"`

  - `"mcp-client-2025-11-20"`

  - `"dev-full-thinking-2025-05-14"`

  - `"interleaved-thinking-2025-05-14"`

  - `"code-execution-2025-05-22"`

  - `"context-1m-2025-08-07"`

  - `"context-management-2025-06-27"`

  - `"model-context-window-exceeded-2025-08-26"`

  - `"fast-mode-2026-02-01"`

  - `"output-300k-2026-03-24"`

  - `"user-profiles-2026-03-24"`

  - `"user-profiles-2026-08-18"`

  - `"user-profiles-2026-09-04"`

  - `"advisor-tool-2026-03-01"`

  - `"managed-agents-2026-04-01"`

  - `"dreaming-2026-04-21"`

  - `"thinking-token-count-2026-05-13"`

  - `"server-side-fallback-2026-06-01"`

  - `"server-side-fallback-2026-07-01"`

  - `"fallback-credit-2026-06-01"`

  - `"fallback-credit-2026-07-01"`

  - `"agent-memory-2026-07-22"`

  - `"mid-conversation-tool-changes-2026-07-01"`

  - `"compact-2026-01-12"`

  - `"computer-use-2025-11-24"`

  - `"mcp-tunnels-2026-06-22"`

  - `"structured-outputs-2025-11-13"`

  - `"task-budgets-2026-03-13"`

  - `"thinking-display-updates-2026-08-18"`

  - `"mid-conversation-output-config-2026-07-01"`

  - `"thinking-binding-controls-2026-08-01"`

  - `"mid-conversation-system-clear-at-2026-08-21"`

  - `"compact-2026-09-04"`

  - `"inline-tools-2026-09-15"`

  - `"mcp-client-2026-09-15"`

  - `"ce-plugins-2026-09-01"`

  - `"spend-limit-reads-2026-09-26"`

  - `"telemetry-destinations-2026-08-11"`

  - `"webhooks-2026-10-07"`

  - `"admin-user-sign-out-2026-10-08"`

  - `"message-threads-2026-08-12"`

  - `"analytics-usage-cost-2026-08-24"`

  - `"experimental-claude-tag-2026-10-21"`

  - `"admin-ip-allowlist-2026-10-22"`

  - `"ce-claude-code-managed-settings-2026-10-06"`

  - `"ce-connectors-2026-09-16"`

  - `"ce-project-tags-2026-10-09"`

  - `"efs-2026-10-01"`

  - `"google-managed-data-controls-2026-09-01"`

  - `"mcp-client-2026-11-21"`

  - `"platform-efs-attestation-2026-11-05"`

  - `"resumption-2026-10-08"`

  - `"thinking-display-titles-2026-12-01"`

  - `"user-profiles-billing-2026-10-01"`

- `"anthropic-workspace-id": optional string`

  Optional header to select the Workspace for this request. The value is a Workspace ID (for example, `wrkspc_011CZkZaBF1tNoB5wlCeusgy`).

  This header is needed only for credentials that can act on more than one Workspace. A credential that belongs to a specific Workspace may omit it; if sent, it must match that Workspace.
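
The optional headers above can be attached only when they are needed. This is a minimal sketch, assuming multiple beta versions are sent as one comma-separated `anthropic-beta` value. The `cancel_batch` function and the `BETAS` and `WORKSPACE_ID` variables are hypothetical.

```bash
# Hypothetical helper: cancel batch $1, adding optional headers only when set.
cancel_batch() {
  batch_id=$1
  # Reuse the positional parameters as the list of curl arguments.
  set -- -X POST \
    -H 'Content-Length: 0' \
    -H 'anthropic-version: 2026-10-21' \
    -H "Authorization: Bearer $ANTHROPIC_API_KEY"
  if [ -n "${BETAS:-}" ]; then
    # Assumption: BETAS is a comma-separated list of beta names.
    set -- "$@" -H "anthropic-beta: $BETAS"
  fi
  if [ -n "${WORKSPACE_ID:-}" ]; then
    set -- "$@" -H "anthropic-workspace-id: $WORKSPACE_ID"
  fi
  curl -sS "https://api.anthropic.com/v1/messages/batches/$batch_id/cancel" "$@"
}
```

With a multi-Workspace credential, for example, call `WORKSPACE_ID=wrkspc_011CZkZaBF1tNoB5wlCeusgy cancel_batch "$MESSAGE_BATCH_ID"`.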

## Returns

- `BetaMessageBatch object`

  - `type: "message_batch"`

    Object type.

    For Message Batches, this is always `"message_batch"`.

    default: message_batch

  - `id: string`

    Unique object identifier.

    The format and length of IDs may change over time.

  - `archived_at: string or null`

    RFC 3339 datetime string representing the time at which the Message Batch was archived and its results became unavailable.

    format: date-time

  - `cancel_initiated_at: string or null`

    RFC 3339 datetime string representing the time at which cancellation was initiated for the Message Batch. Specified only if cancellation was initiated.

    format: date-time

  - `created_at: string`

    RFC 3339 datetime string representing the time at which the Message Batch was created.

    format: date-time

  - `ended_at: string or null`

    RFC 3339 datetime string representing the time at which processing for the Message Batch ended. Specified only once processing ends.

    Processing ends when every request in a Message Batch has succeeded, errored, been canceled, or expired.

    format: date-time

  - `expires_at: string`

    RFC 3339 datetime string representing the time at which the Message Batch will expire and end processing, which is 24 hours after creation.

    format: date-time

  - `processing_status: "in_progress" or "canceling" or "ended"`

    Processing status of the Message Batch.

    - `"in_progress"`

    - `"canceling"`

    - `"ended"`

  - `request_counts: BetaMessageBatchRequestCounts`

    Tallies requests within the Message Batch, categorized by their status.

    Requests start as `processing` and move to one of the other statuses only once processing of the entire batch ends. The sum of all values always matches the total number of requests in the batch.

    - `canceled: number`

      Number of requests in the Message Batch that have been canceled.

      This is zero until processing of the entire Message Batch has ended.

      default: 0

    - `errored: number`

      Number of requests in the Message Batch that encountered an error.

      This is zero until processing of the entire Message Batch has ended.

      default: 0

    - `expired: number`

      Number of requests in the Message Batch that have expired.

      This is zero until processing of the entire Message Batch has ended.

      default: 0

    - `processing: number`

      Number of requests in the Message Batch that are processing.

      default: 0

    - `succeeded: number`

      Number of requests in the Message Batch that have completed successfully.

      This is zero until processing of the entire Message Batch has ended.

      default: 0

  - `results_url: string or null`

    URL to a `.jsonl` file containing the results of the Message Batch requests. Specified only once processing ends.

    Results in the file are not guaranteed to be in the same order as requests. Use the `custom_id` field to match results to requests.
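
Since results are unordered, canceled requests have to be identified by `custom_id` rather than by line position. The sketch below assumes each line of the `.jsonl` file has a `result` object whose first key is `type`, with the value `"canceled"` for canceled requests; that shape is not defined on this page. The `canceled_ids` function and the sample lines are hypothetical.

```bash
# Hypothetical helper: read .jsonl results on stdin and print the custom_id
# of each canceled request.
# Assumption: canceled lines contain "result":{"type":"canceled"...}.
canceled_ids() {
  sed -n '/"result": *{ *"type": *"canceled"/s/.*"custom_id": *"\([^"]*\)".*/\1/p'
}

# Illustrative sample lines, deliberately out of request order.
sample_results='{"custom_id":"req-3","result":{"type":"canceled"}}
{"custom_id":"req-1","result":{"type":"succeeded"}}
{"custom_id":"req-2","result":{"type":"canceled"}}'

printf '%s\n' "$sample_results" | canceled_ids
# req-3
# req-2
```

To run it on a real batch, download the file at `results_url` and pipe it into `canceled_ids`.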

## Errors

Any method can also return the general [HTTP errors](https://platform.claude.com/docs/en/api/errors?sdk=http).

Each code below is the value of `error.details.error_code` in the response body.

- `claude_code_key_creator_not_member` (HTTP status 400)

  The API key belongs to the Claude Code workspace, and the user who created it is no longer a member of the organization or of that workspace.

- `organization_on_hold` (HTTP status 400)

  Anthropic has disabled the organization for trust and safety reasons. An organization disabled for any other reason, such as billing, does not get this code. `appeal_url`, when present, is where the organization can appeal.
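
Both codes share HTTP status 400, so a client has to read `error_code` to tell them apart. This is a minimal sketch, assuming `error_code` and `appeal_url` each appear at most once in the body. The helper names and messages are hypothetical.

```bash
# Hypothetical helper: print the string value of JSON key $1 from stdin.
field() {
  sed -n "s/.*\"$1\": *\"\([^\"]*\)\".*/\1/p"
}

# Hypothetical helper: read an error body on stdin and print a short summary.
explain_error() {
  body=$(cat)
  code=$(printf '%s\n' "$body" | field error_code)
  case "$code" in
    claude_code_key_creator_not_member)
      echo "key creator is no longer a member" ;;
    organization_on_hold)
      # appeal_url is optional, so fall back when it is absent.
      url=$(printf '%s\n' "$body" | field appeal_url)
      echo "organization on hold; appeal: ${url:-not provided}" ;;
    *)
      echo "general HTTP error" ;;
  esac
}

# Illustrative body without appeal_url.
echo '{"error":{"details":{"error_code":"organization_on_hold"}}}' \
  | explain_error
# organization on hold; appeal: not provided
```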

## Example

```bash
# The request has no body, so Content-Length is set to 0.
curl "https://api.anthropic.com/v1/messages/batches/$MESSAGE_BATCH_ID/cancel" \
    -X POST \
    -H 'Content-Length: 0' \
    -H 'anthropic-version: 2026-10-21' \
    -H "Authorization: Bearer $ANTHROPIC_API_KEY"
```

### Response (200)

```json
{
  "id": "msgbatch_013Zva2CMHLNnXjNJJKqJ2EF",
  "archived_at": "2024-08-20T18:37:24.100435Z",
  "cancel_initiated_at": "2024-08-20T18:37:24.100435Z",
  "created_at": "2024-08-20T18:37:24.100435Z",
  "ended_at": "2024-08-20T18:37:24.100435Z",
  "expires_at": "2024-08-20T18:37:24.100435Z",
  "processing_status": "in_progress",
  "request_counts": {
    "canceled": 10,
    "errored": 30,
    "expired": 10,
    "processing": 100,
    "succeeded": 50
  },
  "results_url": "https://api.anthropic.com/v1/messages/batches/msgbatch_013Zva2CMHLNnXjNJJKqJ2EF/results",
  "type": "message_batch"
}
```
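
The `request_counts` values always sum to the total number of requests, so once processing ends they show what share of the batch was canceled. The following is a minimal sketch; the helper names and the counts in the sample batch are hypothetical, and `sed` stands in for a real JSON parser.

```bash
# Hypothetical helper: print the integer value of count $1 from stdin.
count_of() {
  sed -n "s/.*\"$1\": *\([0-9][0-9]*\).*/\1/p"
}

# Hypothetical helper: read a batch object on stdin and print canceled/total.
cancel_summary() {
  batch=$(cat)
  total=0
  # Add up all five statuses to recover the total number of requests.
  for name in canceled errored expired processing succeeded; do
    n=$(printf '%s\n' "$batch" | count_of "$name")
    total=$((total + ${n:-0}))
  done
  canceled=$(printf '%s\n' "$batch" | count_of canceled)
  echo "canceled ${canceled:-0} of $total"
}

# Illustrative counts for a batch whose processing has ended.
echo '{"processing_status":"ended","request_counts":{"canceled":10,"errored":30,"expired":10,"processing":0,"succeeded":150}}' \
  | cancel_summary
# canceled 10 of 200
```

While the batch is still `canceling`, the summary reports zero canceled requests because that count is populated only after processing ends.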

## Example (Claude Platform on AWS)

```bash
# Signs the request with AWS SigV4 (--aws-sigv4 requires curl 7.75.0 or later).
curl "https://aws-external-anthropic.$AWS_REGION.api.aws/v1/messages/batches/$MESSAGE_BATCH_ID/cancel" \
    -X POST \
    -H 'anthropic-version: 2026-10-21' \
    --aws-sigv4 "aws:amz:$AWS_REGION:aws-external-anthropic" \
    --user "$AWS_ACCESS_KEY_ID:$AWS_SECRET_ACCESS_KEY" \
    -H "x-amz-security-token: $AWS_SESSION_TOKEN" \
    -H "anthropic-workspace-id: $ANTHROPIC_AWS_WORKSPACE_ID"
```

## Example (Google Cloud, Anthropic managed)

```bash
# Authenticates with an access token from Application Default Credentials.
curl "https://claude.googleapis.com/v1/projects/$ANTHROPIC_GOOGLE_CLOUD_PROJECT/locations/global/workspaces/$ANTHROPIC_GOOGLE_CLOUD_WORKSPACE_ID/invoke/v1/messages/batches/$MESSAGE_BATCH_ID/cancel" \
    -X POST \
    -H 'Content-Length: 0' \
    -H 'anthropic-version: 2026-10-21' \
    -H "Authorization: Bearer $(gcloud auth application-default print-access-token)"
```