---
title: Certificates
url: https://platform.claude.com/docs/en/api/beta/tunnels/certificates
---

# Certificates

## Create Tunnel Certificate

**POST** `/v1/tunnels/{tunnel_id}/certificates`

The Tunnels API is in research preview. It requires the `anthropic-beta: mcp-tunnels-2026-06-22` header and may change without a deprecation period. It supersedes the Admin API endpoints at `/v1/organizations/tunnels`, which remain available during a migration window.

Registers a public CA certificate on a tunnel. When Anthropic terminates the inner TLS session, it verifies the gateway's server certificate against this CA. A tunnel holds at most two non-archived certificates.
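Because the gateway's server certificate is checked against the registered CA, it can help to run a similar check locally before registering. This is a minimal sketch, assuming OpenSSL 1.1.0 or later and a self-signed CA. The function name and file arguments are hypothetical, and the local check only approximates the verification Anthropic performs.

```bash
# Hypothetical helper: check that a server certificate chains to the given CA.
check_gateway_chain() {
  local ca_pem="$1" server_pem="$2"
  # -trusted uses only this file as the trust anchor and skips the system store.
  # -purpose sslserver also requires the certificate to be usable for a TLS server.
  openssl verify -trusted "$ca_pem" -purpose sslserver "$server_pem"
}
```

For example, `check_gateway_chain ca.pem gateway.pem` exits non-zero when the chain does not verify.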

### Path parameters

- `tunnel_id: string`

  ID of the tunnel (`tnl_...`).

### Headers

- `"anthropic-version": optional string`

  The version of the Claude API you want to use.

  Read more about [versioning and our version history](https://platform.claude.com/docs/en/api/versioning?sdk=http).

- `"anthropic-beta": optional array of AnthropicBeta`

  This endpoint is in beta: requests must send `mcp-tunnels-2026-06-22` in this header.

  - `string`

  - `"computer-use-2024-10-22"`

  - `"computer-use-2025-01-24"`

  - `"output-128k-2025-02-19"`

  - `"mcp-client-2025-04-04"`

  - `"mcp-client-2025-11-20"`

  - `"dev-full-thinking-2025-05-14"`

  - `"interleaved-thinking-2025-05-14"`

  - `"code-execution-2025-05-22"`

  - `"context-1m-2025-08-07"`

  - `"context-management-2025-06-27"`

  - `"model-context-window-exceeded-2025-08-26"`

  - `"fast-mode-2026-02-01"`

  - `"output-300k-2026-03-24"`

  - `"user-profiles-2026-03-24"`

  - `"user-profiles-2026-08-18"`

  - `"user-profiles-2026-09-04"`

  - `"advisor-tool-2026-03-01"`

  - `"managed-agents-2026-04-01"`

  - `"dreaming-2026-04-21"`

  - `"thinking-token-count-2026-05-13"`

  - `"server-side-fallback-2026-06-01"`

  - `"server-side-fallback-2026-07-01"`

  - `"fallback-credit-2026-06-01"`

  - `"fallback-credit-2026-07-01"`

  - `"agent-memory-2026-07-22"`

  - `"mid-conversation-tool-changes-2026-07-01"`

  - `"compact-2026-01-12"`

  - `"computer-use-2025-11-24"`

  - `"mcp-tunnels-2026-06-22"`

  - `"structured-outputs-2025-11-13"`

  - `"task-budgets-2026-03-13"`

  - `"thinking-display-updates-2026-08-18"`

  - `"mid-conversation-output-config-2026-07-01"`

  - `"thinking-binding-controls-2026-08-01"`

  - `"mid-conversation-system-clear-at-2026-08-21"`

  - `"compact-2026-09-04"`

  - `"inline-tools-2026-09-15"`

  - `"mcp-client-2026-09-15"`

  - `"ce-plugins-2026-09-01"`

  - `"spend-limit-reads-2026-09-26"`

  - `"telemetry-destinations-2026-08-11"`

  - `"webhooks-2026-10-07"`

  - `"admin-user-sign-out-2026-10-08"`

  - `"message-threads-2026-08-12"`

  - `"analytics-usage-cost-2026-08-24"`

  - `"experimental-claude-tag-2026-10-21"`

  - `"admin-ip-allowlist-2026-10-22"`

  - `"ce-claude-code-managed-settings-2026-10-06"`

  - `"ce-connectors-2026-09-16"`

  - `"ce-project-tags-2026-10-09"`

  - `"efs-2026-10-01"`

  - `"google-managed-data-controls-2026-09-01"`

  - `"mcp-client-2026-11-21"`

  - `"platform-efs-attestation-2026-11-05"`

  - `"resumption-2026-10-08"`

  - `"thinking-display-titles-2026-12-01"`

  - `"user-profiles-billing-2026-10-01"`

- `"anthropic-workspace-id": optional string`

  Optional header to select the Workspace for this request. The value is a Workspace ID (for example, `wrkspc_011CZkZaBF1tNoB5wlCeusgy`).

  Only needed for credentials that can act on more than one Workspace. A credential that belongs to a specific Workspace may omit it; if sent, it must match that Workspace.
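The header rules above can be sketched as a small wrapper that always sends the beta header and adds the Workspace header only when one is configured. The function name `tunnels_curl` and the `ANTHROPIC_WORKSPACE_ID` variable are assumptions made for this sketch; the version value and authorization scheme are taken from this page's curl examples.

```bash
# Hypothetical wrapper around curl for Tunnels API requests.
tunnels_curl() {
  # ANTHROPIC_WORKSPACE_ID is an assumed variable name; leave it unset for
  # credentials that belong to a single Workspace.
  if [ -n "${ANTHROPIC_WORKSPACE_ID:-}" ]; then
    set -- -H "anthropic-workspace-id: $ANTHROPIC_WORKSPACE_ID" "$@"
  fi
  # Remaining arguments (URL, method, body) are passed through unchanged.
  curl -sS \
    -H 'anthropic-version: 2026-10-21' \
    -H 'anthropic-beta: mcp-tunnels-2026-06-22' \
    -H "Authorization: Bearer $ANTHROPIC_API_KEY" \
    "$@"
}
```

A call such as `tunnels_curl "https://api.anthropic.com/v1/tunnels/$TUNNEL_ID/certificates"` then works for both kinds of credential.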

### Body parameters

- `ca_certificate_pem: string`

  PEM-encoded X.509 CA certificate. Must contain exactly one certificate and no private-key material. Maximum 8KB.

  maxLength: 8192
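The three constraints on `ca_certificate_pem` can be checked locally before sending a request. This is a rough pre-flight sketch: `check_ca_pem` is a hypothetical name, it inspects only the PEM markers and the file size, and it assumes an ASCII file so that bytes equal characters. It does not parse the certificate or confirm that it is a CA.

```bash
# Hypothetical pre-flight check mirroring the documented body constraints.
check_ca_pem() {
  local pem="$1" certs size
  [ -r "$pem" ] || { echo "cannot read $pem" >&2; return 1; }

  # Exactly one certificate block (grep exits non-zero when the count is 0).
  certs=$(grep -c -e '-----BEGIN CERTIFICATE-----' "$pem" || true)
  if [ "$certs" -ne 1 ]; then
    echo "expected 1 certificate, found $certs" >&2
    return 1
  fi

  # No private key: matches PKCS#8, RSA, EC, and encrypted key markers.
  if grep -q 'PRIVATE KEY-----' "$pem"; then
    echo "file contains private-key material" >&2
    return 1
  fi

  # Assumption: the PEM is ASCII, so byte count equals character count.
  size=$(wc -c < "$pem")
  if [ "$size" -gt 8192 ]; then
    echo "file exceeds 8192 bytes" >&2
    return 1
  fi
}
```

Rejecting key material on the client side also keeps a private key from being sent over the network by mistake.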

### Returns

- `BetaTunnelCertificate object`

  A CA certificate attached to a tunnel.

  - `type: "tunnel_certificate"`

  - `id: string`

    Unique identifier for the certificate, prefixed with `tcrt_`.

  - `archived_at: string or null`

    RFC 3339 datetime string indicating when the certificate was archived, or `null` if it is still in the trusted set.

    format: date-time

  - `created_at: string`

    RFC 3339 datetime string indicating when the certificate was registered.

    format: date-time

  - `expires_at: string or null`

    RFC 3339 datetime string indicating when the certificate expires, or `null` if it does not expire.

    format: date-time

  - `fingerprint: string`

    Lowercase hex SHA-256 fingerprint of the certificate's DER encoding.

  - `tunnel_id: string`

    ID of the tunnel the certificate is registered against.
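To match a returned `fingerprint` to a local file, the same digest can be computed on the client. A PEM body is the Base64 encoding of the DER bytes, so decoding it and hashing the result should yield a comparable value. This sketch assumes GNU coreutils (`base64 -d`, `sha256sum`), a file with a single certificate, and a fingerprint without separators; `pem_fingerprint` is a hypothetical name.

```bash
# Hypothetical helper: lowercase hex SHA-256 of a certificate's DER encoding.
# Pipeline: keep the certificate block, drop the marker lines, strip CRs,
# decode Base64 to DER, hash it, and keep only the digest field.
pem_fingerprint() {
  sed -n '/-----BEGIN CERTIFICATE-----/,/-----END CERTIFICATE-----/p' "$1" \
    | sed '/-----/d' \
    | tr -d '\r' \
    | base64 -d \
    | sha256sum \
    | cut -d' ' -f1
}
```

Hashing the PEM file directly would give a different value, since the fingerprint covers the DER bytes rather than the text encoding.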

### Example

```bash
curl https://api.anthropic.com/v1/tunnels/$TUNNEL_ID/certificates \
    -H 'Content-Type: application/json' \
    -H 'anthropic-version: 2026-10-21' \
    -H 'anthropic-beta: mcp-tunnels-2026-06-22' \
    -H "Authorization: Bearer $ANTHROPIC_API_KEY" \
    -d '{
          "ca_certificate_pem": "ca_certificate_pem"
        }'
```
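A real PEM spans several lines, and those newlines must be escaped inside the JSON string. One way to build the body from a file is sketched here, assuming `jq` is installed; the function name and its arguments are hypothetical.

```bash
# Hypothetical helper: register the CA certificate stored in a PEM file.
create_tunnel_certificate() {
  local tunnel_id="$1" pem_file="$2"
  # -R reads raw text and -s slurps it into one string; jq escapes the newlines.
  jq -Rs '{ca_certificate_pem: .}' < "$pem_file" \
    | curl -sS "https://api.anthropic.com/v1/tunnels/$tunnel_id/certificates" \
        -H 'Content-Type: application/json' \
        -H 'anthropic-version: 2026-10-21' \
        -H 'anthropic-beta: mcp-tunnels-2026-06-22' \
        -H "Authorization: Bearer $ANTHROPIC_API_KEY" \
        --data-binary @-
}
```

Call it as `create_tunnel_certificate "$TUNNEL_ID" ca.pem`. Reading the body from standard input avoids shell quoting problems, and `--data-binary` makes curl send a POST.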

#### Response (200)

```json
{
  "id": "id",
  "archived_at": "2019-12-27T18:11:19.117Z",
  "created_at": "2019-12-27T18:11:19.117Z",
  "expires_at": "2019-12-27T18:11:19.117Z",
  "fingerprint": "fingerprint",
  "tunnel_id": "tunnel_id",
  "type": "tunnel_certificate"
}
```

## Get Tunnel Certificate

**GET** `/v1/tunnels/{tunnel_id}/certificates/{certificate_id}`

The Tunnels API is in research preview. It requires the `anthropic-beta: mcp-tunnels-2026-06-22` header and may change without a deprecation period. It supersedes the Admin API endpoints at `/v1/organizations/tunnels`, which remain available during a migration window.

Fetches a tunnel certificate by ID.

### Path parameters

- `tunnel_id: string`

  ID of the tunnel (`tnl_...`).

- `certificate_id: string`

  ID of the certificate (`tcrt_...`).

### Headers

- `"anthropic-version": optional string`

  The version of the Claude API you want to use.

  Read more about [versioning and our version history](https://platform.claude.com/docs/en/api/versioning?sdk=http).

- `"anthropic-beta": optional array of AnthropicBeta`

  This endpoint is in beta: requests must send `mcp-tunnels-2026-06-22` in this header.

  - `string`

  - `"computer-use-2024-10-22"`

  - `"computer-use-2025-01-24"`

  - `"output-128k-2025-02-19"`

  - `"mcp-client-2025-04-04"`

  - `"mcp-client-2025-11-20"`

  - `"dev-full-thinking-2025-05-14"`

  - `"interleaved-thinking-2025-05-14"`

  - `"code-execution-2025-05-22"`

  - `"context-1m-2025-08-07"`

  - `"context-management-2025-06-27"`

  - `"model-context-window-exceeded-2025-08-26"`

  - `"fast-mode-2026-02-01"`

  - `"output-300k-2026-03-24"`

  - `"user-profiles-2026-03-24"`

  - `"user-profiles-2026-08-18"`

  - `"user-profiles-2026-09-04"`

  - `"advisor-tool-2026-03-01"`

  - `"managed-agents-2026-04-01"`

  - `"dreaming-2026-04-21"`

  - `"thinking-token-count-2026-05-13"`

  - `"server-side-fallback-2026-06-01"`

  - `"server-side-fallback-2026-07-01"`

  - `"fallback-credit-2026-06-01"`

  - `"fallback-credit-2026-07-01"`

  - `"agent-memory-2026-07-22"`

  - `"mid-conversation-tool-changes-2026-07-01"`

  - `"compact-2026-01-12"`

  - `"computer-use-2025-11-24"`

  - `"mcp-tunnels-2026-06-22"`

  - `"structured-outputs-2025-11-13"`

  - `"task-budgets-2026-03-13"`

  - `"thinking-display-updates-2026-08-18"`

  - `"mid-conversation-output-config-2026-07-01"`

  - `"thinking-binding-controls-2026-08-01"`

  - `"mid-conversation-system-clear-at-2026-08-21"`

  - `"compact-2026-09-04"`

  - `"inline-tools-2026-09-15"`

  - `"mcp-client-2026-09-15"`

  - `"ce-plugins-2026-09-01"`

  - `"spend-limit-reads-2026-09-26"`

  - `"telemetry-destinations-2026-08-11"`

  - `"webhooks-2026-10-07"`

  - `"admin-user-sign-out-2026-10-08"`

  - `"message-threads-2026-08-12"`

  - `"analytics-usage-cost-2026-08-24"`

  - `"experimental-claude-tag-2026-10-21"`

  - `"admin-ip-allowlist-2026-10-22"`

  - `"ce-claude-code-managed-settings-2026-10-06"`

  - `"ce-connectors-2026-09-16"`

  - `"ce-project-tags-2026-10-09"`

  - `"efs-2026-10-01"`

  - `"google-managed-data-controls-2026-09-01"`

  - `"mcp-client-2026-11-21"`

  - `"platform-efs-attestation-2026-11-05"`

  - `"resumption-2026-10-08"`

  - `"thinking-display-titles-2026-12-01"`

  - `"user-profiles-billing-2026-10-01"`

- `"anthropic-workspace-id": optional string`

  Optional header to select the Workspace for this request. The value is a Workspace ID (for example, `wrkspc_011CZkZaBF1tNoB5wlCeusgy`).

  Only needed for credentials that can act on more than one Workspace. A credential that belongs to a specific Workspace may omit it; if sent, it must match that Workspace.

### Returns

- `BetaTunnelCertificate object`

  A CA certificate attached to a tunnel.

  - `type: "tunnel_certificate"`

  - `id: string`

    Unique identifier for the certificate, prefixed with `tcrt_`.

  - `archived_at: string or null`

    RFC 3339 datetime string indicating when the certificate was archived, or `null` if it is still in the trusted set.

    format: date-time

  - `created_at: string`

    RFC 3339 datetime string indicating when the certificate was registered.

    format: date-time

  - `expires_at: string or null`

    RFC 3339 datetime string indicating when the certificate expires, or `null` if it does not expire.

    format: date-time

  - `fingerprint: string`

    Lowercase hex SHA-256 fingerprint of the certificate's DER encoding.

  - `tunnel_id: string`

    ID of the tunnel the certificate is registered against.

### Example

```bash
curl "https://api.anthropic.com/v1/tunnels/$TUNNEL_ID/certificates/$CERTIFICATE_ID" \
    -H 'anthropic-version: 2026-10-21' \
    -H 'anthropic-beta: mcp-tunnels-2026-06-22' \
    -H "Authorization: Bearer $ANTHROPIC_API_KEY"
```

#### Response (200)

```json
{
  "id": "id",
  "archived_at": "2019-12-27T18:11:19.117Z",
  "created_at": "2019-12-27T18:11:19.117Z",
  "expires_at": "2019-12-27T18:11:19.117Z",
  "fingerprint": "fingerprint",
  "tunnel_id": "tunnel_id",
  "type": "tunnel_certificate"
}
```
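The two nullable timestamps can be combined into a single status for monitoring. This is a sketch under stated assumptions: `jq` is installed, timestamps are in UTC with a `Z` suffix as in the sample response, and the function name and the labels `archived`, `expired`, and `active` are illustrative rather than part of the API.

```bash
# Hypothetical helper: fetch a certificate and print an illustrative status label.
certificate_status() {
  local tunnel_id="$1" certificate_id="$2"
  # -f suppresses the body on HTTP errors, so a failure prints no label.
  curl -sSf "https://api.anthropic.com/v1/tunnels/$tunnel_id/certificates/$certificate_id" \
      -H 'anthropic-version: 2026-10-21' \
      -H 'anthropic-beta: mcp-tunnels-2026-06-22' \
      -H "Authorization: Bearer $ANTHROPIC_API_KEY" \
    | jq -r '
        # Assumption: UTC timestamps, so string order follows time order.
        if .archived_at != null then "archived"
        elif .expires_at != null and .expires_at <= (now | floor | todate) then "expired"
        else "active"
        end'
}
```

Checking `archived_at` first reflects that an archived certificate is outside the trusted set regardless of its expiry date.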

## List Tunnel Certificates

**GET** `/v1/tunnels/{tunnel_id}/certificates`

The Tunnels API is in research preview. It requires the `anthropic-beta: mcp-tunnels-2026-06-22` header and may change without a deprecation period. It supersedes the Admin API endpoints at `/v1/organizations/tunnels`, which remain available during a migration window.

Lists the certificates registered on a tunnel. Archived certificates are excluded unless `include_archived` is `true`.

### Path parameters

- `tunnel_id: string`

  ID of the tunnel (`tnl_...`).

### Query parameters

- `include_archived: optional boolean`

  Whether to include archived certificates in the results. Defaults to `false`.

- `limit: optional number`

  Maximum number of certificates to return per page. Defaults to 20, maximum 1000.

  format: int32, maximum: 1000

- `page: optional string`

  Opaque pagination cursor: the `next_page` value from a previous `list_tunnel_certificates` response.

### Headers

- `"anthropic-version": optional string`

  The version of the Claude API you want to use.

  Read more about [versioning and our version history](https://platform.claude.com/docs/en/api/versioning?sdk=http).

- `"anthropic-beta": optional array of AnthropicBeta`

  This endpoint is in beta: requests must send `mcp-tunnels-2026-06-22` in this header.

  - `string`

  - `"computer-use-2024-10-22"`

  - `"computer-use-2025-01-24"`

  - `"output-128k-2025-02-19"`

  - `"mcp-client-2025-04-04"`

  - `"mcp-client-2025-11-20"`

  - `"dev-full-thinking-2025-05-14"`

  - `"interleaved-thinking-2025-05-14"`

  - `"code-execution-2025-05-22"`

  - `"context-1m-2025-08-07"`

  - `"context-management-2025-06-27"`

  - `"model-context-window-exceeded-2025-08-26"`

  - `"fast-mode-2026-02-01"`

  - `"output-300k-2026-03-24"`

  - `"user-profiles-2026-03-24"`

  - `"user-profiles-2026-08-18"`

  - `"user-profiles-2026-09-04"`

  - `"advisor-tool-2026-03-01"`

  - `"managed-agents-2026-04-01"`

  - `"dreaming-2026-04-21"`

  - `"thinking-token-count-2026-05-13"`

  - `"server-side-fallback-2026-06-01"`

  - `"server-side-fallback-2026-07-01"`

  - `"fallback-credit-2026-06-01"`

  - `"fallback-credit-2026-07-01"`

  - `"agent-memory-2026-07-22"`

  - `"mid-conversation-tool-changes-2026-07-01"`

  - `"compact-2026-01-12"`

  - `"computer-use-2025-11-24"`

  - `"mcp-tunnels-2026-06-22"`

  - `"structured-outputs-2025-11-13"`

  - `"task-budgets-2026-03-13"`

  - `"thinking-display-updates-2026-08-18"`

  - `"mid-conversation-output-config-2026-07-01"`

  - `"thinking-binding-controls-2026-08-01"`

  - `"mid-conversation-system-clear-at-2026-08-21"`

  - `"compact-2026-09-04"`

  - `"inline-tools-2026-09-15"`

  - `"mcp-client-2026-09-15"`

  - `"ce-plugins-2026-09-01"`

  - `"spend-limit-reads-2026-09-26"`

  - `"telemetry-destinations-2026-08-11"`

  - `"webhooks-2026-10-07"`

  - `"admin-user-sign-out-2026-10-08"`

  - `"message-threads-2026-08-12"`

  - `"analytics-usage-cost-2026-08-24"`

  - `"experimental-claude-tag-2026-10-21"`

  - `"admin-ip-allowlist-2026-10-22"`

  - `"ce-claude-code-managed-settings-2026-10-06"`

  - `"ce-connectors-2026-09-16"`

  - `"ce-project-tags-2026-10-09"`

  - `"efs-2026-10-01"`

  - `"google-managed-data-controls-2026-09-01"`

  - `"mcp-client-2026-11-21"`

  - `"platform-efs-attestation-2026-11-05"`

  - `"resumption-2026-10-08"`

  - `"thinking-display-titles-2026-12-01"`

  - `"user-profiles-billing-2026-10-01"`

- `"anthropic-workspace-id": optional string`

  Optional header to select the Workspace for this request. The value is a Workspace ID (for example, `wrkspc_011CZkZaBF1tNoB5wlCeusgy`).

  Only needed for credentials that can act on more than one Workspace. A credential that belongs to a specific Workspace may omit it; if sent, it must match that Workspace.

### Returns

- `data: array of BetaTunnelCertificate`

  List of certificates, ordered by `created_at` descending.

  - `type: "tunnel_certificate"`

  - `id: string`

    Unique identifier for the certificate, prefixed with `tcrt_`.

  - `archived_at: string or null`

    RFC 3339 datetime string indicating when the certificate was archived, or `null` if it is still in the trusted set.

    format: date-time

  - `created_at: string`

    RFC 3339 datetime string indicating when the certificate was registered.

    format: date-time

  - `expires_at: string or null`

    RFC 3339 datetime string indicating when the certificate expires, or `null` if it does not expire.

    format: date-time

  - `fingerprint: string`

    Lowercase hex SHA-256 fingerprint of the certificate's DER encoding.

  - `tunnel_id: string`

    ID of the tunnel the certificate is registered against.

- `next_page: string or null`

  Pagination cursor for the next page, or `null` if there are no more results.

### Example

```bash
curl "https://api.anthropic.com/v1/tunnels/$TUNNEL_ID/certificates" \
    -H 'anthropic-version: 2026-10-21' \
    -H 'anthropic-beta: mcp-tunnels-2026-06-22' \
    -H "Authorization: Bearer $ANTHROPIC_API_KEY"
```

#### Response (200)

```json
{
  "data": [
    {
      "id": "id",
      "archived_at": "2019-12-27T18:11:19.117Z",
      "created_at": "2019-12-27T18:11:19.117Z",
      "expires_at": "2019-12-27T18:11:19.117Z",
      "fingerprint": "fingerprint",
      "tunnel_id": "tunnel_id",
      "type": "tunnel_certificate"
    }
  ],
  "next_page": "next_page"
}
```
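Pagination mostly matters when archived certificates are included, since at most two are non-archived. A minimal cursor loop might look like this sketch, which assumes `jq` is installed, that the boolean is serialized as the literal `true` in the query string, and that `next_page` is passed back as `page`. The function name and the page size of 100 are arbitrary choices.

```bash
# Hypothetical helper: print the ID of every certificate, archived or not.
list_all_certificate_ids() {
  local tunnel_id="$1" page="" response
  while :; do
    # Rebuild the query parameters; add the cursor after the first page.
    set -- --data-urlencode 'include_archived=true' --data-urlencode 'limit=100'
    if [ -n "$page" ]; then
      set -- "$@" --data-urlencode "page=$page"
    fi

    # -G appends the encoded parameters to the URL and sends a GET.
    response=$(curl -sSf -G "https://api.anthropic.com/v1/tunnels/$tunnel_id/certificates" \
      -H 'anthropic-version: 2026-10-21' \
      -H 'anthropic-beta: mcp-tunnels-2026-06-22' \
      -H "Authorization: Bearer $ANTHROPIC_API_KEY" \
      "$@") || return 1

    printf '%s\n' "$response" | jq -r '.data[].id'

    # A null cursor becomes an empty string and ends the loop.
    page=$(printf '%s\n' "$response" | jq -r '.next_page // empty')
    [ -n "$page" ] || break
  done
}
```

The cursor is opaque, so it is URL-encoded and passed back unmodified rather than parsed.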

## Archive Tunnel Certificate

**POST** `/v1/tunnels/{tunnel_id}/certificates/{certificate_id}/archive`

The Tunnels API is in research preview. It requires the `anthropic-beta: mcp-tunnels-2026-06-22` header and may change without a deprecation period. It supersedes the Admin API endpoints at `/v1/organizations/tunnels`, which remain available during a migration window.

Archives a tunnel certificate, removing it from the set Anthropic trusts for the tunnel. The certificate record is retained. Archiving the last non-archived certificate is permitted; the tunnel rejects MCP traffic until a new certificate is added.
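Since the API permits archiving the last certificate, a script may want its own guard against taking the tunnel offline. This sketch assumes `jq` is installed, and `archive_unless_last` is a hypothetical name. It is a best-effort client-side check: it is not atomic with the archive call, and it does not look at whether the remaining certificate has expired.

```bash
# Hypothetical helper: archive a certificate only if another one stays trusted.
archive_unless_last() {
  local tunnel_id="$1" certificate_id="$2" base response others
  base="https://api.anthropic.com/v1/tunnels/$tunnel_id/certificates"
  # Reuse the positional parameters to hold the shared headers.
  set -- -H 'anthropic-version: 2026-10-21' \
         -H 'anthropic-beta: mcp-tunnels-2026-06-22' \
         -H "Authorization: Bearer $ANTHROPIC_API_KEY"

  # The default listing excludes archived certificates, so one page is enough.
  response=$(curl -sSf "$base" "$@") || return 1
  others=$(printf '%s\n' "$response" \
    | jq --arg id "$certificate_id" '[.data[] | select(.id != $id)] | length') || return 1

  if [ "$others" -eq 0 ]; then
    echo "refusing to archive the last non-archived certificate" >&2
    return 1
  fi
  curl -sSf "$base/$certificate_id/archive" -X POST -H 'Content-Length: 0' "$@"
}
```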

### Path parameters

- `tunnel_id: string`

  ID of the tunnel (`tnl_...`).

- `certificate_id: string`

  ID of the certificate to archive (`tcrt_...`).

### Headers

- `"anthropic-version": optional string`

  The version of the Claude API you want to use.

  Read more about [versioning and our version history](https://platform.claude.com/docs/en/api/versioning?sdk=http).

- `"anthropic-beta": optional array of AnthropicBeta`

  This endpoint is in beta: requests must send `mcp-tunnels-2026-06-22` in this header.

  - `string`

  - `"computer-use-2024-10-22"`

  - `"computer-use-2025-01-24"`

  - `"output-128k-2025-02-19"`

  - `"mcp-client-2025-04-04"`

  - `"mcp-client-2025-11-20"`

  - `"dev-full-thinking-2025-05-14"`

  - `"interleaved-thinking-2025-05-14"`

  - `"code-execution-2025-05-22"`

  - `"context-1m-2025-08-07"`

  - `"context-management-2025-06-27"`

  - `"model-context-window-exceeded-2025-08-26"`

  - `"fast-mode-2026-02-01"`

  - `"output-300k-2026-03-24"`

  - `"user-profiles-2026-03-24"`

  - `"user-profiles-2026-08-18"`

  - `"user-profiles-2026-09-04"`

  - `"advisor-tool-2026-03-01"`

  - `"managed-agents-2026-04-01"`

  - `"dreaming-2026-04-21"`

  - `"thinking-token-count-2026-05-13"`

  - `"server-side-fallback-2026-06-01"`

  - `"server-side-fallback-2026-07-01"`

  - `"fallback-credit-2026-06-01"`

  - `"fallback-credit-2026-07-01"`

  - `"agent-memory-2026-07-22"`

  - `"mid-conversation-tool-changes-2026-07-01"`

  - `"compact-2026-01-12"`

  - `"computer-use-2025-11-24"`

  - `"mcp-tunnels-2026-06-22"`

  - `"structured-outputs-2025-11-13"`

  - `"task-budgets-2026-03-13"`

  - `"thinking-display-updates-2026-08-18"`

  - `"mid-conversation-output-config-2026-07-01"`

  - `"thinking-binding-controls-2026-08-01"`

  - `"mid-conversation-system-clear-at-2026-08-21"`

  - `"compact-2026-09-04"`

  - `"inline-tools-2026-09-15"`

  - `"mcp-client-2026-09-15"`

  - `"ce-plugins-2026-09-01"`

  - `"spend-limit-reads-2026-09-26"`

  - `"telemetry-destinations-2026-08-11"`

  - `"webhooks-2026-10-07"`

  - `"admin-user-sign-out-2026-10-08"`

  - `"message-threads-2026-08-12"`

  - `"analytics-usage-cost-2026-08-24"`

  - `"experimental-claude-tag-2026-10-21"`

  - `"admin-ip-allowlist-2026-10-22"`

  - `"ce-claude-code-managed-settings-2026-10-06"`

  - `"ce-connectors-2026-09-16"`

  - `"ce-project-tags-2026-10-09"`

  - `"efs-2026-10-01"`

  - `"google-managed-data-controls-2026-09-01"`

  - `"mcp-client-2026-11-21"`

  - `"platform-efs-attestation-2026-11-05"`

  - `"resumption-2026-10-08"`

  - `"thinking-display-titles-2026-12-01"`

  - `"user-profiles-billing-2026-10-01"`

- `"anthropic-workspace-id": optional string`

  Optional header to select the Workspace for this request. The value is a Workspace ID (for example, `wrkspc_011CZkZaBF1tNoB5wlCeusgy`).

  Only needed for credentials that can act on more than one Workspace. A credential that belongs to a specific Workspace may omit it; if sent, it must match that Workspace.

### Returns

- `BetaTunnelCertificate object`

  A CA certificate attached to a tunnel.

  - `type: "tunnel_certificate"`

  - `id: string`

    Unique identifier for the certificate, prefixed with `tcrt_`.

  - `archived_at: string or null`

    RFC 3339 datetime string indicating when the certificate was archived, or `null` if it is still in the trusted set.

    format: date-time

  - `created_at: string`

    RFC 3339 datetime string indicating when the certificate was registered.

    format: date-time

  - `expires_at: string or null`

    RFC 3339 datetime string indicating when the certificate expires, or `null` if it does not expire.

    format: date-time

  - `fingerprint: string`

    Lowercase hex SHA-256 fingerprint of the certificate's DER encoding.

  - `tunnel_id: string`

    ID of the tunnel the certificate is registered against.

### Example

```bash
curl "https://api.anthropic.com/v1/tunnels/$TUNNEL_ID/certificates/$CERTIFICATE_ID/archive" \
    -X POST \
    -H 'Content-Length: 0' \
    -H 'anthropic-version: 2026-10-21' \
    -H 'anthropic-beta: mcp-tunnels-2026-06-22' \
    -H "Authorization: Bearer $ANTHROPIC_API_KEY"
```

#### Response (200)

```json
{
  "id": "id",
  "archived_at": "2019-12-27T18:11:19.117Z",
  "created_at": "2019-12-27T18:11:19.117Z",
  "expires_at": "2019-12-27T18:11:19.117Z",
  "fingerprint": "fingerprint",
  "tunnel_id": "tunnel_id",
  "type": "tunnel_certificate"
}
```
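The limit of two non-archived certificates leaves room for an overlap when replacing a CA: register the new one, move the gateway over, then archive the old one. The sequence below is one plausible ordering rather than a documented procedure. It assumes `jq` is installed and that the tunnel currently holds a single non-archived certificate; both function names are hypothetical, and `switch_gateway_certificate` is a placeholder for your own deployment step.

```bash
# Placeholder (assumption): replace with the step that deploys a server
# certificate issued by the new CA to your gateway.
switch_gateway_certificate() {
  printf 'Deploy the new server certificate, then press Enter: ' >&2
  read -r _
}

# Hypothetical helper: rotate the CA while both certificates briefly overlap.
rotate_tunnel_ca() {
  local tunnel_id="$1" new_pem="$2" old_id="$3" base new_id
  base="https://api.anthropic.com/v1/tunnels/$tunnel_id/certificates"
  set -- -H 'anthropic-version: 2026-10-21' \
         -H 'anthropic-beta: mcp-tunnels-2026-06-22' \
         -H "Authorization: Bearer $ANTHROPIC_API_KEY"

  # Register the new CA; stop if no certificate ID comes back.
  new_id=$(jq -Rs '{ca_certificate_pem: .}' < "$new_pem" \
    | curl -sSf "$base" "$@" -H 'Content-Type: application/json' --data-binary @- \
    | jq -r '.id // empty')
  [ -n "$new_id" ] || return 1

  # Both CAs are non-archived while the gateway switches over.
  switch_gateway_certificate || return 1

  # Remove the old CA from the trusted set, then print the new ID.
  curl -sSf "$base/$old_id/archive" -X POST -H 'Content-Length: 0' "$@" > /dev/null || return 1
  echo "$new_id"
}
```

Archiving last means a failure in an earlier step leaves the old certificate trusted, so the tunnel is never left without one.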

## Domain types

### Beta Tunnel Certificate

- `BetaTunnelCertificate object`

  A CA certificate attached to a tunnel.

  - `type: "tunnel_certificate"`

  - `id: string`

    Unique identifier for the certificate, prefixed with `tcrt_`.

  - `archived_at: string or null`

    RFC 3339 datetime string indicating when the certificate was archived, or `null` if it is still in the trusted set.

    format: date-time

  - `created_at: string`

    RFC 3339 datetime string indicating when the certificate was registered.

    format: date-time

  - `expires_at: string or null`

    RFC 3339 datetime string indicating when the certificate expires, or `null` if it does not expire.

    format: date-time

  - `fingerprint: string`

    Lowercase hex SHA-256 fingerprint of the certificate's DER encoding.

  - `tunnel_id: string`

    ID of the tunnel the certificate is registered against.