---
title: Chat
url: https://platform.claude.com/docs/en/api/beta/organization/analytics/apps/chat
---

# Chat

## Chat › Projects

### Get Chat Project Usage

**GET** `/v1/organizations/analytics/apps/chat/projects`

Get per-project activity for a given day or date range, with cursor-based pagination.

Returns activity metrics for each project in the organization, sorted by
project ID. Use `group_by[]` to break projects out per member or per RBAC
group, and `filter[]` to scope results; the parameter descriptions list the
supported dimensions. Available to organizations on a Claude Enterprise
plan. Requires an API key with the `read:analytics` scope.
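
A minimal sketch of a single-day request broken out per member. The URL and headers are copied from the example request on this page. The function name `projects_by_user` is hypothetical, and the sketch assumes `ANTHROPIC_API_KEY` holds a key with the `read:analytics` scope.

```bash
# Hypothetical helper: one UTC day of project activity, grouped by member.
# Assumes ANTHROPIC_API_KEY holds a key with the read:analytics scope.
# Usage: projects_by_user YYYY-MM-DD
projects_by_user() {
  # -G sends the --data-urlencode pairs as the query string of a GET request.
  curl -sS -G https://api.anthropic.com/v1/organizations/analytics/apps/chat/projects \
    -H 'anthropic-version: 2026-10-21' \
    -H "Authorization: Bearer $ANTHROPIC_API_KEY" \
    --data-urlencode "date=$1" \
    --data-urlencode 'group_by[]=user_id'
}
```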

#### Query parameters

- `date: optional string`

  UTC date in YYYY-MM-DD format. The day to get project activity for. Data is typically available with a 1-day lag (varies by query; the error for a too-recent date names the latest available day) and may be revised by a few percent over the following days. No earlier than 2026-01-01.

  format: date

- `ending_date: optional string`

  UTC date in YYYY-MM-DD format. End of the date range (exclusive); only valid with `starting_date`, and at most 366 days after it. Data is typically available with a 1-day lag (varies by query; the error for a too-recent date names the latest available day), so this can be at most today. When omitted, it defaults to today; that default is resolved once, when the first page is served, and reused for the rest of the pagination sequence.

  format: date

- `"filter[]": optional array of string`

  Filters as `dimension:value`, e.g. `filter[]=rbac_group_id:{id}`. Repeat the parameter to combine filters: values for the same dimension are ORed, and different dimensions are ANDed. Supported dimensions on this endpoint: `project_id`, `rbac_group_id`, `user_id`. An unsupported dimension returns 400. At most 100 entries.

  Value forms: `project_id` takes a tagged project ID (`claude_proj_...`). `user_id` takes a tagged user ID (`user_...`), as emitted in responses. `rbac_group_id` takes the tagged ID (`rbac_group_...`, as emitted in responses and by the spend-limits API) or a bare group UUID, and matches users who held the group at any point during each covered UTC day (time-of-usage attribution).

  maxItems: 100

- `"group_by[]": optional array of BetaAnalyticsProjectGroupBy`

  Dimensions to break results out by (e.g. `group_by[]=user_id`). Supported on this endpoint: `rbac_group_id`, `user_id`. An unsupported dimension returns 400. At most 100 entries. Grouped rows carry the requested dimension values as additional fields and paginate via `next_page`, like ungrouped responses.

  `rbac_group_id` attributes a user to every group they held at any point during each covered UTC day, so grouped rows are not an exclusive partition and can sum to more than org-level totals.

  maxItems: 100

  - `"rbac_group_id"`

  - `"user_id"`

- `limit: optional number`

  Number of results per page (1-1000, default 100).

  minimum: 1, maximum: 1000

- `order: optional BetaAnalyticsOrder`

  Sort direction: `asc` or `desc`. Applies to `order_by`, or to the endpoint's default sort field when `order_by` is omitted. Defaults to `asc` for the endpoint's sort column and to `desc` when `order_by` names a metric (a top-N ranking). The only sort field on this endpoint is `project_id`, so the default here is `asc`.

  - `"asc"`

  - `"desc"`

- `order_by: optional string`

  Sort field. Supported on this endpoint: `project_id`, which is also the default. An unsupported value returns 400. If the request also has `group_by[]` or a filter on `rbac_group_id` or `user_id`, sending `order_by` (or `order` without `order_by`) returns 400.

- `page: optional string`

  Opaque cursor from a previous response's `next_page` field.

- `starting_date: optional string`

  UTC date in YYYY-MM-DD format. Start of a date range (inclusive). Use either `date` or `starting_date`, not both. Data is typically available with a 1-day lag (varies by query; the error for a too-recent date names the latest available day) and may be revised by a few percent over the following days. No earlier than 2026-01-01.

  Enables rollup mode, which returns one row per entity aggregated over the whole range. Addable counters are summed across days. A distinct count is never summed where summing could double-count; instead, its range value is recomputed exactly over the window, approximated (typical error under 2%), or null. Creation-event counts are the exception: their per-day values cannot overlap, so their range value is a per-day sum that is itself exact. Each field's own description says which case applies.

  format: date
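
Some of these parameters constrain each other. This minimal sketch checks those combinations on the client before a request is sent. The function name `check_params` and its `name=value` argument format are hypothetical, and it covers only the three combination rules stated above, not value formats or ranges.

```bash
# Hypothetical pre-flight check. Each argument is one name=value query pair.
# Prints a reason to stderr and returns 1 on a disallowed combination.
check_params() {
  local has_date=0 has_start=0 has_end=0 has_order=0 has_breakout=0 p
  for p in "$@"; do
    case $p in
      date=*) has_date=1 ;;
      starting_date=*) has_start=1 ;;
      ending_date=*) has_end=1 ;;
      order=* | order_by=*) has_order=1 ;;
      # A project_id filter does not conflict with sorting, so it is not listed.
      'group_by[]='* | 'filter[]=rbac_group_id:'* | 'filter[]=user_id:'*) has_breakout=1 ;;
    esac
  done

  if [ "$has_date" = 1 ] && [ "$has_start" = 1 ]; then
    echo 'use either date or starting_date, not both' >&2
    return 1
  fi
  if [ "$has_end" = 1 ] && [ "$has_start" = 0 ]; then
    echo 'ending_date is only valid with starting_date' >&2
    return 1
  fi
  if [ "$has_order" = 1 ] && [ "$has_breakout" = 1 ]; then
    echo 'order/order_by cannot be combined with group_by[] or a group/user filter' >&2
    return 1
  fi
}
```

For example, `check_params date=2026-02-01 order=desc` succeeds, while adding `'group_by[]=user_id'` to the same call fails.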

#### Headers

- `"anthropic-version": optional string`

  The version of the Claude API you want to use.

  Read more about [versioning and our version history](https://platform.claude.com/docs/en/api/versioning?sdk=http).

#### Returns

- `data: array of BetaAnalyticsProjectActivity`

  - `created_at: string or null`

    Project creation timestamp in RFC 3339 format. Null if the project was deleted before attribution was recorded.

    format: date-time

  - `created_by: BetaAnalyticsUser or null`

    User who created the project. Null if the project was deleted before attribution was recorded, or if the creator's account no longer exists.

    - `type: "user"`

      Object type. Always `user`.

      default: user

    - `id: string`

      Tagged user identifier (e.g. `user_...`).

    - `email_address: string`

      Email address of the user.

  - `distinct_conversation_count: number or null`

    Number of distinct conversations in the project. Null on aggregated rows where a distinct count cannot be computed.

  - `distinct_user_count: number`

    Number of distinct users who used the project on the requested day or, in date-range mode, over the requested window. The range value is recomputed as an exact distinct count over the window, never a sum of per-day values.

  - `message_count: number`

    Number of messages sent in the project on the requested day or, in date-range mode, summed across the days in the requested window.

  - `project_id: string`

    Tagged project identifier (e.g. `claude_proj_...`).

  - `project_name: string`

    Name of the project.

  - `rbac_group_id: optional string or null`

    Tagged RBAC group identifier (`rbac_group_...`), matching the spend-limits API spelling. Present only when the request grouped by `rbac_group_id`.

  - `rbac_group_name: optional string or null`

    Resolved RBAC group display name, alongside `rbac_group_id` when name resolution is available. Null if the group has been deleted or its name could not be resolved; `rbac_group_id` remains the stable key.

  - `user_id: optional string or null`

    Tagged user identifier (e.g. `user_...`). Present only when the request grouped by `user_id`.

- `next_page: string or null`

  Opaque cursor for the next page, or null if there are no more results. Pass it as the `page` query parameter.
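
A toy sketch of why `distinct_user_count` should not be added up across days or across RBAC groups. The input rows, IDs, and function names are hypothetical and are not API output; each row is a bucket (a day or a group) followed by a user.

```bash
# Hypothetical helpers. Each stdin line is "bucket user".
# Counts distinct users per bucket and adds the counts together.
sum_of_bucket_distinct() { awk '!seen[$1, $2]++ { n++ } END { print n + 0 }'; }
# Counts each user once, regardless of bucket.
overall_distinct() { awk '!seen[$2]++ { n++ } END { print n + 0 }'; }

# Made-up data: user_a is active on both days.
by_day='2026-02-01 user_a
2026-02-01 user_a
2026-02-01 user_b
2026-02-02 user_a'

# Made-up data: user_a held both groups.
by_group='rbac_group_x user_a
rbac_group_y user_a
rbac_group_y user_b
rbac_group_y user_c'

printf '%s\n' "$by_day" | sum_of_bucket_distinct    # prints 3
printf '%s\n' "$by_day" | overall_distinct          # prints 2
printf '%s\n' "$by_group" | sum_of_bucket_distinct  # prints 4
printf '%s\n' "$by_group" | overall_distinct        # prints 3
```

In both cases the sum overcounts `user_a`. For a per-project user count over a window, a `starting_date` request without `group_by[]` avoids this.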

#### Example

```bash
curl https://api.anthropic.com/v1/organizations/analytics/apps/chat/projects \
    -H 'anthropic-version: 2026-10-21' \
    -H "Authorization: Bearer $ANTHROPIC_API_KEY"
```
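
The same request can be extended to rollup mode with filters. This minimal sketch scopes a date range to one RBAC group and any of several projects; the function name `range_for_group` and its argument order are hypothetical.

```bash
# Hypothetical helper: rollup over [START, END) for one group and several projects.
# Usage: range_for_group START END GROUP_ID PROJECT_ID...
range_for_group() {
  local start="$1" end="$2" group="$3" id
  shift 3

  # Replace each project ID argument with a curl filter option.
  # Repeated project_id filters are ORed together.
  for id in "$@"; do
    set -- "$@" --data-urlencode "filter[]=project_id:$id"
    shift
  done

  # The rbac_group_id filter is a different dimension, so it is ANDed.
  curl -sS -G https://api.anthropic.com/v1/organizations/analytics/apps/chat/projects \
    -H 'anthropic-version: 2026-10-21' \
    -H "Authorization: Bearer $ANTHROPIC_API_KEY" \
    --data-urlencode "starting_date=$start" \
    --data-urlencode "ending_date=$end" \
    --data-urlencode "filter[]=rbac_group_id:$group" \
    "$@"
}
```

Because `ending_date` is exclusive, passing `2026-02-01` and `2026-03-01` covers exactly February 2026.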

##### Response (200)

```json
{
  "data": [
    {
      "created_at": "2019-12-27T18:11:19.117Z",
      "created_by": {
        "id": "id",
        "email_address": "email_address",
        "type": "user"
      },
      "distinct_conversation_count": 0,
      "distinct_user_count": 0,
      "message_count": 0,
      "project_id": "project_id",
      "project_name": "project_name",
      "rbac_group_id": "rbac_group_id",
      "rbac_group_name": "rbac_group_name",
      "user_id": "user_id"
    }
  ],
  "next_page": "next_page"
}
```
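
To read every page, send each response's `next_page` back as `page` until it is null. This is a minimal sketch: the function name `fetch_all_pages` is hypothetical, and it assumes that the other query parameters are repeated on every page and that the cursor contains no escaped characters.

```bash
# Hypothetical helper: print every page of results for one UTC day.
# Usage: fetch_all_pages YYYY-MM-DD
fetch_all_pages() {
  local url=https://api.anthropic.com/v1/organizations/analytics/apps/chat/projects
  local cursor='' body
  while :; do
    # Assumption: date and limit are resent on each page.
    # The page parameter is added only once a cursor exists.
    # --fail makes curl exit nonzero on HTTP errors such as 400.
    body=$(curl -sS --fail -G "$url" \
      -H 'anthropic-version: 2026-10-21' \
      -H "Authorization: Bearer $ANTHROPIC_API_KEY" \
      --data-urlencode "date=$1" \
      --data-urlencode 'limit=1000' \
      ${cursor:+--data-urlencode "page=$cursor"}) || return 1
    printf '%s\n' "$body"

    # Extract a string next_page; null does not match, leaving cursor empty.
    # Assumption: the cursor contains no escaped characters.
    cursor=$(printf '%s\n' "$body" |
      sed -n 's/.*"next_page"[[:space:]]*:[[:space:]]*"\([^"]*\)".*/\1/p')
    [ -n "$cursor" ] || break
  done
}
```

The `sed` expression keeps the sketch free of extra dependencies; a real JSON parser is more robust for production use.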