---
title: Claude Code
url: https://platform.claude.com/docs/en/api/beta/organization/claude_code
---

# Claude Code

## Claude Code › Managed Settings › Configuration

### Get Claude Code Managed Settings Configuration

**GET** `/v1/organizations/claude_code/managed_settings/configuration`

Retrieve the organization's Claude Code managed settings mode and RBAC Group order.

**Accepted credentials:** an organization-level Admin API key with the `read:claude_code_managed_settings` scope.

Every request must include the beta header `anthropic-beta: ce-claude-code-managed-settings-2026-10-06`. A request without it, or from an organization not enabled for this beta, returns `404`. The Claude Code Managed Settings API is in beta and is available to Claude Enterprise organizations only.

#### Headers

- `"anthropic-version": optional string`

  The version of the Claude API you want to use.

  Read more about [versioning and our version history](https://platform.claude.com/docs/en/api/versioning?sdk=http).

- `"anthropic-beta": array of AnthropicBeta`

  This endpoint is in beta: requests must send `ce-claude-code-managed-settings-2026-10-06` in this header.

  - `string`

  - `"computer-use-2024-10-22"`

  - `"computer-use-2025-01-24"`

  - `"output-128k-2025-02-19"`

  - `"mcp-client-2025-04-04"`

  - `"mcp-client-2025-11-20"`

  - `"dev-full-thinking-2025-05-14"`

  - `"interleaved-thinking-2025-05-14"`

  - `"code-execution-2025-05-22"`

  - `"context-1m-2025-08-07"`

  - `"context-management-2025-06-27"`

  - `"model-context-window-exceeded-2025-08-26"`

  - `"fast-mode-2026-02-01"`

  - `"output-300k-2026-03-24"`

  - `"user-profiles-2026-03-24"`

  - `"user-profiles-2026-08-18"`

  - `"user-profiles-2026-09-04"`

  - `"advisor-tool-2026-03-01"`

  - `"managed-agents-2026-04-01"`

  - `"dreaming-2026-04-21"`

  - `"thinking-token-count-2026-05-13"`

  - `"server-side-fallback-2026-06-01"`

  - `"server-side-fallback-2026-07-01"`

  - `"fallback-credit-2026-06-01"`

  - `"fallback-credit-2026-07-01"`

  - `"agent-memory-2026-07-22"`

  - `"mid-conversation-tool-changes-2026-07-01"`

  - `"compact-2026-01-12"`

  - `"computer-use-2025-11-24"`

  - `"mcp-tunnels-2026-06-22"`

  - `"structured-outputs-2025-11-13"`

  - `"task-budgets-2026-03-13"`

  - `"thinking-display-updates-2026-08-18"`

  - `"mid-conversation-output-config-2026-07-01"`

  - `"thinking-binding-controls-2026-08-01"`

  - `"mid-conversation-system-clear-at-2026-08-21"`

  - `"compact-2026-09-04"`

  - `"inline-tools-2026-09-15"`

  - `"mcp-client-2026-09-15"`

  - `"ce-plugins-2026-09-01"`

  - `"spend-limit-reads-2026-09-26"`

  - `"telemetry-destinations-2026-08-11"`

  - `"webhooks-2026-10-07"`

  - `"admin-user-sign-out-2026-10-08"`

  - `"message-threads-2026-08-12"`

  - `"analytics-usage-cost-2026-08-24"`

  - `"experimental-claude-tag-2026-10-21"`

  - `"admin-ip-allowlist-2026-10-22"`

  - `"ce-claude-code-managed-settings-2026-10-06"`

  - `"ce-connectors-2026-09-16"`

  - `"ce-project-tags-2026-10-09"`

  - `"efs-2026-10-01"`

  - `"google-managed-data-controls-2026-09-01"`

  - `"mcp-client-2026-11-21"`

  - `"platform-efs-attestation-2026-11-05"`

  - `"resumption-2026-10-08"`

  - `"thinking-display-titles-2026-12-01"`

  - `"user-profiles-billing-2026-10-01"`

#### Returns

- `BetaClaudeCodeManagedSettingsConfiguration object`

  - `type: "claude_code_managed_settings_configuration"`

    Always `claude_code_managed_settings_configuration`.

    default: claude_code_managed_settings_configuration

  - `mode: BetaClaudeCodeManagedSettingsMode`

    How the organization serves managed settings. In `organization` mode, every member receives the organization settings, which are set in claude.ai. In `rbac_groups` mode, each member receives the settings of the first RBAC Group in `rbac_group_order` that they belong to. A member in none of those groups receives the default settings, or no settings if no default is set.

    - `BetaClaudeCodeManagedSettingsOrganizationMode object`

      - `type: "organization"`

        Always `organization`.

        default: organization

    - `BetaClaudeCodeManagedSettingsRBACGroupsMode object`

      - `type: "rbac_groups"`

        Always `rbac_groups`.

        default: rbac_groups

  - `mode_updated_at: string or null`

    When the mode last changed, in RFC 3339 format, or `null` if it never has.

    format: date-time

  - `rbac_group_order: array of string`

    The ID of every RBAC Group with settings, deleted groups included, highest precedence first.

  - `rbac_group_order_version: string`

    An opaque version identifier for `rbac_group_order` that changes whenever the order does. Send it back when you submit a new order.
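
The `mode` and `rbac_group_order` rules above can be modeled locally. This is a minimal sketch, not the service's implementation: the function `resolve_settings`, its arguments, and the group IDs `rbac_group_a` and `rbac_group_b` are hypothetical, and it assumes IDs contain no whitespace.

```bash
# Hypothetical helper: prints which settings a member would receive.
# Usage: resolve_settings MODE ORDER MEMBER_GROUPS HAS_DEFAULT
# ORDER and MEMBER_GROUPS are space-separated IDs; HAS_DEFAULT is yes or no.
resolve_settings() {
  mode=$1
  order=$2
  member_groups=$3
  has_default=$4

  # In organization mode, group membership does not matter.
  if [ "$mode" = organization ]; then
    echo organization
    return
  fi

  # In rbac_groups mode, the first group in ORDER that the member is in wins.
  for group in $order; do
    case " $member_groups " in
      *" $group "*)
        echo "$group"
        return
        ;;
    esac
  done

  # No listed group matched: fall back to the default settings, if any.
  if [ "$has_default" = yes ]; then echo default; else echo none; fi
}

# The member is in both hypothetical groups, so the earlier one in ORDER wins.
resolve_settings rbac_groups "rbac_group_a rbac_group_b" "rbac_group_b rbac_group_a" yes
# prints rbac_group_a
```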

#### Example

```bash
curl https://api.anthropic.com/v1/organizations/claude_code/managed_settings/configuration \
    -H 'anthropic-version: 2026-10-21' \
    -H 'anthropic-beta: ce-claude-code-managed-settings-2026-10-06' \
    -H "Authorization: Bearer $ANTHROPIC_API_KEY"
```

##### Response (200)

```json
{
  "mode": {
    "type": "organization"
  },
  "mode_updated_at": "2019-12-27T18:11:19.117Z",
  "rbac_group_order": [
    "rbac_group_012rppKaSVsmTo6NqRDXQXNF"
  ],
  "rbac_group_order_version": "rbac_group_order_version",
  "type": "claude_code_managed_settings_configuration"
}
```

### Update Claude Code Managed Settings Configuration

**POST** `/v1/organizations/claude_code/managed_settings/configuration`

Change the organization's Claude Code managed settings mode, the RBAC Group order, or both, in one atomic write.

To change the order, send `rbac_group_order` with the `rbac_group_order_version` from the read that the change is based on. If the order has changed since that read, the request returns `409`: read the configuration again and retry. To switch modes only if the order has not changed, send the current `rbac_group_order` and `rbac_group_order_version` with the new `mode`.
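
One way to follow this read, change, and retry cycle is sketched below, moving one group to the highest precedence. The helpers `config_api` and `move_to_front` and the limit of three attempts are hypothetical. The sketch assumes the group already has settings, the key holds both the read and write scopes, and IDs and version strings contain no spaces or escaped characters, since it parses JSON with `sed`.

```bash
# Hypothetical wrapper around the configuration endpoint; extra arguments go to curl.
config_api() {
  curl -sS https://api.anthropic.com/v1/organizations/claude_code/managed_settings/configuration \
    -H 'anthropic-version: 2026-10-21' \
    -H 'anthropic-beta: ce-claude-code-managed-settings-2026-10-06' \
    -H "Authorization: Bearer $ANTHROPIC_API_KEY" \
    "$@"
}

# Hypothetical helper: moves one RBAC Group to the front of the order.
move_to_front() {
  target=$1
  for attempt in 1 2 3; do # assumption: three attempts is enough
    # Read the current configuration and flatten it to one line.
    config=$(config_api --fail) || return 1
    config=$(printf '%s' "$config" | tr -d ' \n')
    version=$(printf '%s\n' "$config" |
      sed -n 's/.*"rbac_group_order_version":"\([^"]*\)".*/\1/p')
    ids=$(printf '%s\n' "$config" |
      sed -n 's/.*"rbac_group_order":\[\([^]]*\)].*/\1/p' | tr -d '"' | tr ',' ' ')

    # Rebuild the order from this read: target first, every other ID once.
    order="\"$target\""
    for id in $ids; do
      [ "$id" = "$target" ] || order="$order,\"$id\""
    done

    status=$(config_api -o /dev/null -w '%{http_code}' \
      -H 'Content-Type: application/json' \
      -d "{\"rbac_group_order\":[$order],\"rbac_group_order_version\":\"$version\"}")
    case $status in
      200) return 0 ;;
      409) continue ;; # the order changed since the read, so read it again
      *)
        echo "reorder failed with HTTP $status on attempt $attempt" >&2
        return 1
        ;;
    esac
  done
  return 1
}
```

The order is rebuilt from each fresh read rather than resent, so a retry after `409` keeps the other writer's changes to the remaining groups.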

If the organization has no RBAC Group settings and no default settings, a switch to `rbac_groups` mode copies the organization settings into a new default in the same write, so members keep the settings they had. The copy does not follow later changes to the organization settings. If the organization settings cannot be copied, the request returns `400` and changes nothing. If they cannot be read, exceed 1 MiB, or are not valid, set the default settings first so that the switch does not need the copy.

After a switch to `rbac_groups` mode, a member in no listed RBAC Group no longer receives the organization settings. They receive the default settings, or no settings if no default is set.
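
The copy rule and the fallback rule above combine into three outcomes for such a member. This is a rough local model of those rules: `fallback_after_switch` and its `yes`/`no` arguments are hypothetical, and it assumes the copy succeeds when one is needed.

```bash
# Hypothetical helper: prints what a member in no listed RBAC Group receives
# right after a switch to rbac_groups mode.
# Usage: fallback_after_switch HAS_GROUP_SETTINGS HAS_DEFAULT (each yes or no)
fallback_after_switch() {
  has_group_settings=$1
  has_default=$2

  if [ "$has_default" = yes ]; then
    # A default already exists, so nothing is copied.
    echo "existing default settings"
  elif [ "$has_group_settings" = no ]; then
    # No group settings and no default: assumes the copy succeeds.
    echo "new default copied from the organization settings"
  else
    # Group settings exist but no default does, so nothing is copied.
    echo "no settings"
  fi
}

fallback_after_switch yes no # prints "no settings"
```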

**Accepted credentials:** an organization-level Admin API key with the `write:claude_code_managed_settings` scope.

Every request must include the beta header `anthropic-beta: ce-claude-code-managed-settings-2026-10-06`. A request without it, or from an organization not enabled for this beta, returns `404`. The Claude Code Managed Settings API is in beta and is available to Claude Enterprise organizations only.

A write that returns `503` may still have been applied. It is safe to retry.
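
A minimal retry sketch follows. The function `post_configuration`, the four attempts, and the doubling delay are assumptions for illustration, not values the API prescribes.

```bash
# Hypothetical helper: POSTs a JSON body, retries on 503, prints the last HTTP status.
post_configuration() {
  body=$1
  delay=1 # assumption: start at one second and double after each 503
  for attempt in 1 2 3 4; do
    status=$(curl -sS https://api.anthropic.com/v1/organizations/claude_code/managed_settings/configuration \
      -o /dev/null -w '%{http_code}' \
      -H 'Content-Type: application/json' \
      -H 'anthropic-version: 2026-10-21' \
      -H 'anthropic-beta: ce-claude-code-managed-settings-2026-10-06' \
      -H "Authorization: Bearer $ANTHROPIC_API_KEY" \
      -d "$body")

    # Stop on any status other than 503, or after the last attempt.
    if [ "$status" != 503 ] || [ "$attempt" = 4 ]; then
      break
    fi
    sleep "$delay"
    delay=$((delay * 2))
  done
  echo "$status"
}
```

For example, `post_configuration '{"mode": {"type": "rbac_groups"}}'` requests a mode switch. If the body reorders groups and an earlier attempt did apply, the version has presumably changed, so a retry may return `409`.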

#### Headers

- `"anthropic-version": optional string`

  The version of the Claude API you want to use.

  Read more about [versioning and our version history](https://platform.claude.com/docs/en/api/versioning?sdk=http).

- `"anthropic-beta": array of AnthropicBeta`

  This endpoint is in beta: requests must send `ce-claude-code-managed-settings-2026-10-06` in this header.

  - `string`

  - `"computer-use-2024-10-22"`

  - `"computer-use-2025-01-24"`

  - `"output-128k-2025-02-19"`

  - `"mcp-client-2025-04-04"`

  - `"mcp-client-2025-11-20"`

  - `"dev-full-thinking-2025-05-14"`

  - `"interleaved-thinking-2025-05-14"`

  - `"code-execution-2025-05-22"`

  - `"context-1m-2025-08-07"`

  - `"context-management-2025-06-27"`

  - `"model-context-window-exceeded-2025-08-26"`

  - `"fast-mode-2026-02-01"`

  - `"output-300k-2026-03-24"`

  - `"user-profiles-2026-03-24"`

  - `"user-profiles-2026-08-18"`

  - `"user-profiles-2026-09-04"`

  - `"advisor-tool-2026-03-01"`

  - `"managed-agents-2026-04-01"`

  - `"dreaming-2026-04-21"`

  - `"thinking-token-count-2026-05-13"`

  - `"server-side-fallback-2026-06-01"`

  - `"server-side-fallback-2026-07-01"`

  - `"fallback-credit-2026-06-01"`

  - `"fallback-credit-2026-07-01"`

  - `"agent-memory-2026-07-22"`

  - `"mid-conversation-tool-changes-2026-07-01"`

  - `"compact-2026-01-12"`

  - `"computer-use-2025-11-24"`

  - `"mcp-tunnels-2026-06-22"`

  - `"structured-outputs-2025-11-13"`

  - `"task-budgets-2026-03-13"`

  - `"thinking-display-updates-2026-08-18"`

  - `"mid-conversation-output-config-2026-07-01"`

  - `"thinking-binding-controls-2026-08-01"`

  - `"mid-conversation-system-clear-at-2026-08-21"`

  - `"compact-2026-09-04"`

  - `"inline-tools-2026-09-15"`

  - `"mcp-client-2026-09-15"`

  - `"ce-plugins-2026-09-01"`

  - `"spend-limit-reads-2026-09-26"`

  - `"telemetry-destinations-2026-08-11"`

  - `"webhooks-2026-10-07"`

  - `"admin-user-sign-out-2026-10-08"`

  - `"message-threads-2026-08-12"`

  - `"analytics-usage-cost-2026-08-24"`

  - `"experimental-claude-tag-2026-10-21"`

  - `"admin-ip-allowlist-2026-10-22"`

  - `"ce-claude-code-managed-settings-2026-10-06"`

  - `"ce-connectors-2026-09-16"`

  - `"ce-project-tags-2026-10-09"`

  - `"efs-2026-10-01"`

  - `"google-managed-data-controls-2026-09-01"`

  - `"mcp-client-2026-11-21"`

  - `"platform-efs-attestation-2026-11-05"`

  - `"resumption-2026-10-08"`

  - `"thinking-display-titles-2026-12-01"`

  - `"user-profiles-billing-2026-10-01"`

#### Body parameters

- `mode: optional BetaClaudeCodeManagedSettingsModeParam`

  The new mode, as an object such as `{"type": "rbac_groups"}`.

  - `BetaClaudeCodeManagedSettingsOrganizationModeParam object`

    - `type: "organization"`

  - `BetaClaudeCodeManagedSettingsRBACGroupsModeParam object`

    - `type: "rbac_groups"`

- `rbac_group_order: optional array of string`

  Every RBAC Group that has settings, each listed once, in the new order, highest precedence first. Requires `rbac_group_order_version`.

- `rbac_group_order_version: optional string`

  The `rbac_group_order_version` from the read this change is based on. Requires `rbac_group_order`.
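
A body that uses all three parameters switches modes only if the order is unchanged. The sketch below builds one; `configuration_body` and the value `example_version` are hypothetical, and it assumes the inputs need no JSON escaping.

```bash
# Hypothetical helper: prints a request body with a mode, an order, and its version.
# Usage: configuration_body MODE VERSION GROUP_ID...
configuration_body() {
  mode=$1
  version=$2
  shift 2

  # Join the remaining arguments into quoted, comma-separated JSON strings.
  order=
  for id in "$@"; do
    order="$order${order:+,}\"$id\""
  done

  printf '{"mode":{"type":"%s"},"rbac_group_order":[%s],"rbac_group_order_version":"%s"}\n' \
    "$mode" "$order" "$version"
}

# example_version is a placeholder for the version returned by a real read.
configuration_body rbac_groups example_version rbac_group_012rppKaSVsmTo6NqRDXQXNF
```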

#### Returns

- `BetaClaudeCodeManagedSettingsConfiguration object`

  - `type: "claude_code_managed_settings_configuration"`

    Always `claude_code_managed_settings_configuration`.

    default: claude_code_managed_settings_configuration

  - `mode: BetaClaudeCodeManagedSettingsMode`

    How the organization serves managed settings. In `organization` mode, every member receives the organization settings, which are set in claude.ai. In `rbac_groups` mode, each member receives the settings of the first RBAC Group in `rbac_group_order` that they belong to. A member in none of those groups receives the default settings, or no settings if no default is set.

    - `BetaClaudeCodeManagedSettingsOrganizationMode object`

      - `type: "organization"`

        Always `organization`.

        default: organization

    - `BetaClaudeCodeManagedSettingsRBACGroupsMode object`

      - `type: "rbac_groups"`

        Always `rbac_groups`.

        default: rbac_groups

  - `mode_updated_at: string or null`

    When the mode last changed, in RFC 3339 format, or `null` if it never has.

    format: date-time

  - `rbac_group_order: array of string`

    The ID of every RBAC Group with settings, deleted groups included, highest precedence first.

  - `rbac_group_order_version: string`

    An opaque version identifier for `rbac_group_order` that changes whenever the order does. Send it back when you submit a new order.

#### Errors

Any method can also return the general [HTTP errors](https://platform.claude.com/docs/en/api/errors?sdk=http).

Each code below is the value of `error.details.error_code` in the response body.

- `cmek_key_disabled` (HTTP status 400)

  The workspace's customer-managed encryption key is disabled or revoked. Re-enable the key, then retry.

- `request_body_timeout` (HTTP status 400)

  The request body did not finish arriving in time, so nothing was done. Send a smaller body, or send it over a faster connection.

- `settings_document_limit_exceeded` (HTTP status 400)

  The organization has reached its limit of settings documents, counting unused ones. An owner can remove unused documents in claude.ai. Deleting a group's settings or clearing the default settings also frees a document if nothing else uses it. None of these options works once the organization has also reached its settings history limit.

- `settings_history_limit_exceeded` (HTTP status 400)

  The organization has reached its settings history limit, a cap on stored versions of its settings documents. Nothing in the API or claude.ai lowers the count, so contact support. Creating or deleting group settings, creating or clearing the default settings, and reordering are refused. Changing the mode still works, unless it would copy the organization settings into a new default.

- `sandbox_egress_restricted` (HTTP status 403)

  The request came from a Claude sandbox with restricted network access, and such a sandbox is not allowed to make this request. Send it from outside the sandbox, or from a sandbox with unrestricted network access.
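
Several of these codes share HTTP status 400, so a client can branch on `error.details.error_code` instead. In this sketch, `next_step` is hypothetical, the sample body is trimmed to the one documented field, and the `sed` extraction assumes `error_code` appears once in the body.

```bash
# Hypothetical helper: reads an error response body on stdin, prints a next step.
next_step() {
  code=$(sed -n 's/.*"error_code": *"\([^"]*\)".*/\1/p')
  case $code in
    cmek_key_disabled) echo "re-enable the encryption key, then retry" ;;
    request_body_timeout) echo "send a smaller body or use a faster connection" ;;
    settings_document_limit_exceeded) echo "free a settings document, then retry" ;;
    settings_history_limit_exceeded) echo "contact support" ;;
    sandbox_egress_restricted) echo "send the request from outside the restricted sandbox" ;;
    *) echo "see the general HTTP errors" ;; # no code, or one not listed above
  esac
}

# Hypothetical, trimmed error body containing only error.details.error_code.
echo '{"error": {"details": {"error_code": "settings_history_limit_exceeded"}}}' | next_step
# prints "contact support"
```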

#### Example

```bash
curl https://api.anthropic.com/v1/organizations/claude_code/managed_settings/configuration \
    -H 'Content-Type: application/json' \
    -H 'anthropic-version: 2026-10-21' \
    -H 'anthropic-beta: ce-claude-code-managed-settings-2026-10-06' \
    -H "Authorization: Bearer $ANTHROPIC_API_KEY" \
    -d '{}'
```

##### Response (200)

```json
{
  "mode": {
    "type": "organization"
  },
  "mode_updated_at": "2019-12-27T18:11:19.117Z",
  "rbac_group_order": [
    "rbac_group_012rppKaSVsmTo6NqRDXQXNF"
  ],
  "rbac_group_order_version": "rbac_group_order_version",
  "type": "claude_code_managed_settings_configuration"
}
```

## Claude Code › Managed Settings › RBAC Groups

### List RBAC Group Claude Code Managed Settings

**GET** `/v1/organizations/claude_code/managed_settings/rbac_groups`

List the RBAC Groups that have Claude Code managed settings, highest precedence first.

Each entry gives the group's status and timestamps, not its settings. The list includes deleted groups that still have settings, and leaves out the default settings. If the order changes between pages, the request returns `409`: list again from the first page.
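
The paging and restart behavior can be sketched as follows. The function `list_rbac_groups` and the limit of three restarts are hypothetical. The sketch assumes a `null` `next_page` marks the last page and that IDs and tokens contain no escaped characters, since it parses JSON with `grep` and `sed`.

```bash
# Hypothetical helper: prints every listed RBAC Group ID, highest precedence first.
list_rbac_groups() {
  body=$(mktemp)
  ids=
  page=
  restarts=0
  while :; do
    # Send the page token only after the first page.
    if [ -n "$page" ]; then set -- --data-urlencode "page=$page"; else set --; fi
    status=$(curl -sS -G https://api.anthropic.com/v1/organizations/claude_code/managed_settings/rbac_groups \
      -o "$body" -w '%{http_code}' \
      -H 'anthropic-version: 2026-10-21' \
      -H 'anthropic-beta: ce-claude-code-managed-settings-2026-10-06' \
      -H "Authorization: Bearer $ANTHROPIC_API_KEY" \
      -d limit=100 "$@")

    if [ "$status" = 409 ] && [ "$restarts" -lt 3 ]; then # assumption: three restarts
      # The order changed between pages: discard partial results and start over.
      restarts=$((restarts + 1))
      ids=
      page=
      continue
    elif [ "$status" != 200 ]; then
      echo "list failed with HTTP $status" >&2
      rm -f "$body"
      return 1
    fi

    ids="$ids $(grep -o '"rbac_group_id": *"[^"]*"' "$body" | cut -d'"' -f4)"
    # A null next_page does not match this pattern, which leaves page empty.
    page=$(sed -n 's/.*"next_page": *"\([^"]*\)".*/\1/p' "$body")
    [ -n "$page" ] || break
  done
  rm -f "$body"
  for id in $ids; do echo "$id"; done
}
```

Printing only after the last page means a restart never leaves duplicate or out-of-order IDs in the output.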

**Accepted credentials:** an organization-level Admin API key with the `read:claude_code_managed_settings` scope.

Every request must include the beta header `anthropic-beta: ce-claude-code-managed-settings-2026-10-06`. A request without it, or from an organization not enabled for this beta, returns `404`. The Claude Code Managed Settings API is in beta and is available to Claude Enterprise organizations only.

#### Query parameters

- `limit: optional number`

  Number of items to return per page.

  Defaults to `20`. Ranges from `1` to `100`.

  minimum: 1, maximum: 100

- `page: optional string`

  Optionally set to the `next_page` token from the previous response.

#### Headers

- `"anthropic-version": optional string`

  The version of the Claude API you want to use.

  Read more about [versioning and our version history](https://platform.claude.com/docs/en/api/versioning?sdk=http).

- `"anthropic-beta": array of AnthropicBeta`

  This endpoint is in beta: requests must send `ce-claude-code-managed-settings-2026-10-06` in this header.

  - `string`

  - `"computer-use-2024-10-22"`

  - `"computer-use-2025-01-24"`

  - `"output-128k-2025-02-19"`

  - `"mcp-client-2025-04-04"`

  - `"mcp-client-2025-11-20"`

  - `"dev-full-thinking-2025-05-14"`

  - `"interleaved-thinking-2025-05-14"`

  - `"code-execution-2025-05-22"`

  - `"context-1m-2025-08-07"`

  - `"context-management-2025-06-27"`

  - `"model-context-window-exceeded-2025-08-26"`

  - `"fast-mode-2026-02-01"`

  - `"output-300k-2026-03-24"`

  - `"user-profiles-2026-03-24"`

  - `"user-profiles-2026-08-18"`

  - `"user-profiles-2026-09-04"`

  - `"advisor-tool-2026-03-01"`

  - `"managed-agents-2026-04-01"`

  - `"dreaming-2026-04-21"`

  - `"thinking-token-count-2026-05-13"`

  - `"server-side-fallback-2026-06-01"`

  - `"server-side-fallback-2026-07-01"`

  - `"fallback-credit-2026-06-01"`

  - `"fallback-credit-2026-07-01"`

  - `"agent-memory-2026-07-22"`

  - `"mid-conversation-tool-changes-2026-07-01"`

  - `"compact-2026-01-12"`

  - `"computer-use-2025-11-24"`

  - `"mcp-tunnels-2026-06-22"`

  - `"structured-outputs-2025-11-13"`

  - `"task-budgets-2026-03-13"`

  - `"thinking-display-updates-2026-08-18"`

  - `"mid-conversation-output-config-2026-07-01"`

  - `"thinking-binding-controls-2026-08-01"`

  - `"mid-conversation-system-clear-at-2026-08-21"`

  - `"compact-2026-09-04"`

  - `"inline-tools-2026-09-15"`

  - `"mcp-client-2026-09-15"`

  - `"ce-plugins-2026-09-01"`

  - `"spend-limit-reads-2026-09-26"`

  - `"telemetry-destinations-2026-08-11"`

  - `"webhooks-2026-10-07"`

  - `"admin-user-sign-out-2026-10-08"`

  - `"message-threads-2026-08-12"`

  - `"analytics-usage-cost-2026-08-24"`

  - `"experimental-claude-tag-2026-10-21"`

  - `"admin-ip-allowlist-2026-10-22"`

  - `"ce-claude-code-managed-settings-2026-10-06"`

  - `"ce-connectors-2026-09-16"`

  - `"ce-project-tags-2026-10-09"`

  - `"efs-2026-10-01"`

  - `"google-managed-data-controls-2026-09-01"`

  - `"mcp-client-2026-11-21"`

  - `"platform-efs-attestation-2026-11-05"`

  - `"resumption-2026-10-08"`

  - `"thinking-display-titles-2026-12-01"`

  - `"user-profiles-billing-2026-10-01"`

#### Returns

- `data: array of BetaClaudeCodeRBACGroupManagedSettingsSummary`

  The RBAC Groups with settings on this page, highest precedence first.

  - `type: "claude_code_rbac_group_managed_settings_summary"`

    Always `claude_code_rbac_group_managed_settings_summary`.

    default: claude_code_rbac_group_managed_settings_summary

  - `created_at: string`

    When the settings document this group uses was first stored, in RFC 3339 format. This can be earlier than when the group got its settings, and it changes if the group gets a different document.

    format: date-time

  - `rbac_group_id: string`

    The RBAC Group's ID, prefixed `rbac_group_`.

  - `rbac_group_status: BetaClaudeCodeRBACGroupStatus`

    Whether the group is still one of the organization's RBAC Groups. Its `type` is `active` if it is, `deleted` if it is not, and `unknown` if that cannot be checked right now. A deleted group stays in `rbac_group_order`, but its settings match no member.

    - `BetaClaudeCodeRBACGroupStatusActive object`

      - `type: "active"`

        Always `active`.

        default: active

    - `BetaClaudeCodeRBACGroupStatusDeleted object`

      - `type: "deleted"`

        Always `deleted`.

        default: deleted

    - `BetaClaudeCodeRBACGroupStatusUnknown object`

      - `type: "unknown"`

        Always `unknown`.

        default: unknown

  - `updated_at: string`

    When this group's settings or its position in the order last changed, in RFC 3339 format. Its position changes whenever the number of groups ahead of it changes.

    format: date-time

- `next_page: string or null`

  Token to provide as `page` in the subsequent request to retrieve the next page of data.

#### Example

```bash
curl https://api.anthropic.com/v1/organizations/claude_code/managed_settings/rbac_groups \
    -H 'anthropic-version: 2026-10-21' \
    -H 'anthropic-beta: ce-claude-code-managed-settings-2026-10-06' \
    -H "Authorization: Bearer $ANTHROPIC_API_KEY"
```

##### Response (200)

```json
{
  "data": [
    {
      "created_at": "2019-12-27T18:11:19.117Z",
      "rbac_group_id": "rbac_group_012rppKaSVsmTo6NqRDXQXNF",
      "rbac_group_status": {
        "type": "active"
      },
      "type": "claude_code_rbac_group_managed_settings_summary",
      "updated_at": "2019-12-27T18:11:19.117Z"
    }
  ],
  "next_page": "next_page"
}
```

### Get RBAC Group Claude Code Managed Settings

**GET** `/v1/organizations/claude_code/managed_settings/rbac_groups/{rbac_group_id}`

Retrieve an RBAC Group's Claude Code managed settings.

**Accepted credentials:** an organization-level Admin API key with the `read:claude_code_managed_settings` scope.

Every request must include the beta header `anthropic-beta: ce-claude-code-managed-settings-2026-10-06`. A request without it, or from an organization not enabled for this beta, returns `404`. The Claude Code Managed Settings API is in beta and is available to Claude Enterprise organizations only.

#### Path parameters

- `rbac_group_id: string`

  The RBAC Group's ID, prefixed `rbac_group_`.

#### Headers

- `"anthropic-version": optional string`

  The version of the Claude API you want to use.

  Read more about [versioning and our version history](https://platform.claude.com/docs/en/api/versioning?sdk=http).

- `"anthropic-beta": array of AnthropicBeta`

  This endpoint is in beta: requests must send `ce-claude-code-managed-settings-2026-10-06` in this header.

  - `string`

  - `"computer-use-2024-10-22"`

  - `"computer-use-2025-01-24"`

  - `"output-128k-2025-02-19"`

  - `"mcp-client-2025-04-04"`

  - `"mcp-client-2025-11-20"`

  - `"dev-full-thinking-2025-05-14"`

  - `"interleaved-thinking-2025-05-14"`

  - `"code-execution-2025-05-22"`

  - `"context-1m-2025-08-07"`

  - `"context-management-2025-06-27"`

  - `"model-context-window-exceeded-2025-08-26"`

  - `"fast-mode-2026-02-01"`

  - `"output-300k-2026-03-24"`

  - `"user-profiles-2026-03-24"`

  - `"user-profiles-2026-08-18"`

  - `"user-profiles-2026-09-04"`

  - `"advisor-tool-2026-03-01"`

  - `"managed-agents-2026-04-01"`

  - `"dreaming-2026-04-21"`

  - `"thinking-token-count-2026-05-13"`

  - `"server-side-fallback-2026-06-01"`

  - `"server-side-fallback-2026-07-01"`

  - `"fallback-credit-2026-06-01"`

  - `"fallback-credit-2026-07-01"`

  - `"agent-memory-2026-07-22"`

  - `"mid-conversation-tool-changes-2026-07-01"`

  - `"compact-2026-01-12"`

  - `"computer-use-2025-11-24"`

  - `"mcp-tunnels-2026-06-22"`

  - `"structured-outputs-2025-11-13"`

  - `"task-budgets-2026-03-13"`

  - `"thinking-display-updates-2026-08-18"`

  - `"mid-conversation-output-config-2026-07-01"`

  - `"thinking-binding-controls-2026-08-01"`

  - `"mid-conversation-system-clear-at-2026-08-21"`

  - `"compact-2026-09-04"`

  - `"inline-tools-2026-09-15"`

  - `"mcp-client-2026-09-15"`

  - `"ce-plugins-2026-09-01"`

  - `"spend-limit-reads-2026-09-26"`

  - `"telemetry-destinations-2026-08-11"`

  - `"webhooks-2026-10-07"`

  - `"admin-user-sign-out-2026-10-08"`

  - `"message-threads-2026-08-12"`

  - `"analytics-usage-cost-2026-08-24"`

  - `"experimental-claude-tag-2026-10-21"`

  - `"admin-ip-allowlist-2026-10-22"`

  - `"ce-claude-code-managed-settings-2026-10-06"`

  - `"ce-connectors-2026-09-16"`

  - `"ce-project-tags-2026-10-09"`

  - `"efs-2026-10-01"`

  - `"google-managed-data-controls-2026-09-01"`

  - `"mcp-client-2026-11-21"`

  - `"platform-efs-attestation-2026-11-05"`

  - `"resumption-2026-10-08"`

  - `"thinking-display-titles-2026-12-01"`

  - `"user-profiles-billing-2026-10-01"`

#### Returns

- `BetaClaudeCodeRBACGroupManagedSettings object`

  - `type: "claude_code_rbac_group_managed_settings"`

    Always `claude_code_rbac_group_managed_settings`.

    default: claude_code_rbac_group_managed_settings

  - `created_at: string`

    When the settings document this group uses was first stored, in RFC 3339 format. This can be earlier than when the group got its settings, and it changes if the group gets a different document.

    format: date-time

  - `rbac_group_id: string`

    The RBAC Group's ID, prefixed `rbac_group_`.

  - `rbac_group_status: BetaClaudeCodeRBACGroupStatus`

    Whether the group is still one of the organization's RBAC Groups. Its `type` is `active` if it is, `deleted` if it is not, and `unknown` if that cannot be checked right now. A deleted group stays in `rbac_group_order`, but its settings match no member.

    - `BetaClaudeCodeRBACGroupStatusActive object`

      - `type: "active"`

        Always `active`.

        default: active

    - `BetaClaudeCodeRBACGroupStatusDeleted object`

      - `type: "deleted"`

        Always `deleted`.

        default: deleted

    - `BetaClaudeCodeRBACGroupStatusUnknown object`

      - `type: "unknown"`

        Always `unknown`.

        default: unknown

  - `settings: map[unknown] or null`

    The group's settings document, or `null` if it can no longer be read. Replacing the document makes it readable again.

  - `updated_at: string`

    When this group's settings or its position in the order last changed, in RFC 3339 format. Its position changes whenever the number of groups ahead of it changes.

    format: date-time

#### Errors

Any method can also return the general [HTTP errors](https://platform.claude.com/docs/en/api/errors?sdk=http).

Each code below is the value of `error.details.error_code` in the response body.

- `cmek_feature_unsupported` (HTTP status 400)

  This stored settings document currently cannot be read or replaced. Contact support, or, if you no longer need these settings, delete the group's settings or clear the default.

- `cmek_key_disabled` (HTTP status 400)

  The workspace's customer-managed encryption key is disabled or revoked. Re-enable the key, then retry.

- `rbac_group_managed_settings_not_found` (HTTP status 404)

  This RBAC Group has no Claude Code managed settings.
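
A `404` can also come from a missing beta header or an organization not enabled for the beta, so the status alone does not show that a group has no settings. One way to tell the cases apart is sketched below; `get_group_settings` and its exit codes are hypothetical, and the `sed` extraction assumes `error_code` appears once in the body.

```bash
# Hypothetical helper. Exit codes (chosen for this sketch):
# 0 = response printed, 3 = the group has no settings, 1 = any other failure.
get_group_settings() {
  body=$(mktemp)
  status=$(curl -sS "https://api.anthropic.com/v1/organizations/claude_code/managed_settings/rbac_groups/$1" \
    -o "$body" -w '%{http_code}' \
    -H 'anthropic-version: 2026-10-21' \
    -H 'anthropic-beta: ce-claude-code-managed-settings-2026-10-06' \
    -H "Authorization: Bearer $ANTHROPIC_API_KEY")
  code=$(sed -n 's/.*"error_code": *"\([^"]*\)".*/\1/p' "$body")

  if [ "$status" = 200 ]; then
    cat "$body"
    result=0
  elif [ "$code" = rbac_group_managed_settings_not_found ]; then
    # The error code, not the status, identifies the "no settings" case.
    result=3
  else
    echo "request failed with HTTP $status ${code:+($code)}" >&2
    result=1
  fi
  rm -f "$body"
  return "$result"
}
```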

#### Example

```bash
curl "https://api.anthropic.com/v1/organizations/claude_code/managed_settings/rbac_groups/$RBAC_GROUP_ID" \
    -H 'anthropic-version: 2026-10-21' \
    -H 'anthropic-beta: ce-claude-code-managed-settings-2026-10-06' \
    -H "Authorization: Bearer $ANTHROPIC_API_KEY"
```

##### Response (200)

```json
{
  "created_at": "2019-12-27T18:11:19.117Z",
  "rbac_group_id": "rbac_group_012rppKaSVsmTo6NqRDXQXNF",
  "rbac_group_status": {
    "type": "active"
  },
  "settings": {
    "foo": "bar"
  },
  "type": "claude_code_rbac_group_managed_settings",
  "updated_at": "2019-12-27T18:11:19.117Z"
}
```

### Set RBAC Group Claude Code Managed Settings

**POST** `/v1/organizations/claude_code/managed_settings/rbac_groups/{rbac_group_id}`

Create or replace an RBAC Group's Claude Code managed settings.

A group that gets settings for the first time joins the end of `rbac_group_order`, and a group whose settings are replaced keeps its place. Until the group is moved up, its members who also belong to an earlier group keep that earlier group's settings.

In `organization` mode, a write changes no member's settings until the organization switches to `rbac_groups` mode. Once a group has settings, that switch no longer copies the organization settings into default settings. Members in no RBAC Group in `rbac_group_order` then receive no settings unless you set the default settings before the switch.
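
The effect of a write on the order can be modeled locally. This is a small sketch of the placement rule only; `order_after_set` and the group IDs are hypothetical, and it assumes IDs contain no whitespace.

```bash
# Hypothetical helper: prints the order after GROUP_ID's settings are written.
# Usage: order_after_set ORDER GROUP_ID (ORDER is space-separated IDs)
order_after_set() {
  case " $1 " in
    *" $2 "*) echo "$1" ;;     # already listed: the group keeps its place
    *) echo "${1:+$1 }$2" ;;   # not listed: the group joins the end
  esac
}

order_after_set "rbac_group_a rbac_group_b" rbac_group_c
# prints "rbac_group_a rbac_group_b rbac_group_c"
order_after_set "rbac_group_a rbac_group_b" rbac_group_a
# prints "rbac_group_a rbac_group_b"
```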

Get the group's ID from the RBAC Groups API. A single key can hold both the `read:rbac_groups` and `write:claude_code_managed_settings` scopes.

**Accepted credentials:** an organization-level Admin API key with the `write:claude_code_managed_settings` scope.

Every request must include the beta header `anthropic-beta: ce-claude-code-managed-settings-2026-10-06`. A request without it, or from an organization not enabled for this beta, returns `404`. The Claude Code Managed Settings API is in beta and is available to Claude Enterprise organizations only.

A write that returns `503` may still have been applied. It is safe to retry.

#### Path parameters

- `rbac_group_id: string`

  The RBAC Group's ID, prefixed `rbac_group_`.

#### Headers

- `"anthropic-version": optional string`

  The version of the Claude API you want to use.

  Read more about [versioning and our version history](https://platform.claude.com/docs/en/api/versioning?sdk=http).

- `"anthropic-beta": array of AnthropicBeta`

  This endpoint is in beta: requests must send `ce-claude-code-managed-settings-2026-10-06` in this header.

  - `string`

  - `"computer-use-2024-10-22"`

  - `"computer-use-2025-01-24"`

  - `"output-128k-2025-02-19"`

  - `"mcp-client-2025-04-04"`

  - `"mcp-client-2025-11-20"`

  - `"dev-full-thinking-2025-05-14"`

  - `"interleaved-thinking-2025-05-14"`

  - `"code-execution-2025-05-22"`

  - `"context-1m-2025-08-07"`

  - `"context-management-2025-06-27"`

  - `"model-context-window-exceeded-2025-08-26"`

  - `"fast-mode-2026-02-01"`

  - `"output-300k-2026-03-24"`

  - `"user-profiles-2026-03-24"`

  - `"user-profiles-2026-08-18"`

  - `"user-profiles-2026-09-04"`

  - `"advisor-tool-2026-03-01"`

  - `"managed-agents-2026-04-01"`

  - `"dreaming-2026-04-21"`

  - `"thinking-token-count-2026-05-13"`

  - `"server-side-fallback-2026-06-01"`

  - `"server-side-fallback-2026-07-01"`

  - `"fallback-credit-2026-06-01"`

  - `"fallback-credit-2026-07-01"`

  - `"agent-memory-2026-07-22"`

  - `"mid-conversation-tool-changes-2026-07-01"`

  - `"compact-2026-01-12"`

  - `"computer-use-2025-11-24"`

  - `"mcp-tunnels-2026-06-22"`

  - `"structured-outputs-2025-11-13"`

  - `"task-budgets-2026-03-13"`

  - `"thinking-display-updates-2026-08-18"`

  - `"mid-conversation-output-config-2026-07-01"`

  - `"thinking-binding-controls-2026-08-01"`

  - `"mid-conversation-system-clear-at-2026-08-21"`

  - `"compact-2026-09-04"`

  - `"inline-tools-2026-09-15"`

  - `"mcp-client-2026-09-15"`

  - `"ce-plugins-2026-09-01"`

  - `"spend-limit-reads-2026-09-26"`

  - `"telemetry-destinations-2026-08-11"`

  - `"webhooks-2026-10-07"`

  - `"admin-user-sign-out-2026-10-08"`

  - `"message-threads-2026-08-12"`

  - `"analytics-usage-cost-2026-08-24"`

  - `"experimental-claude-tag-2026-10-21"`

  - `"admin-ip-allowlist-2026-10-22"`

  - `"ce-claude-code-managed-settings-2026-10-06"`

  - `"ce-connectors-2026-09-16"`

  - `"ce-project-tags-2026-10-09"`

  - `"efs-2026-10-01"`

  - `"google-managed-data-controls-2026-09-01"`

  - `"mcp-client-2026-11-21"`

  - `"platform-efs-attestation-2026-11-05"`

  - `"resumption-2026-10-08"`

  - `"thinking-display-titles-2026-12-01"`

  - `"user-profiles-billing-2026-10-01"`

#### Body parameters

- `settings: map[unknown]`

  The whole settings document, a JSON object of Claude Code managed settings. It replaces any stored document. At most 1 MiB, measured as compact JSON with non-ASCII characters written as Unicode escapes.
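
Because the limit is measured on compact, escaped JSON, the size of the file on disk can differ from the measured size. This sketch estimates it before sending, assuming Python 3.9 or later for `json.tool --compact`. The helper `settings_size` is hypothetical, and the server's serialization may differ slightly, for example in number formatting.

```bash
# Hypothetical helper: prints the estimated size in bytes of a settings file.
# Returns 1 if the estimate is over 1 MiB and 2 if the file is not valid JSON.
settings_size() {
  # --compact drops optional whitespace; non-ASCII characters are escaped by default.
  compact=$(python3 -m json.tool --compact "$1") || return 2

  # The output is ASCII only, so the character count equals the byte count.
  size=${#compact}
  echo "$size"
  [ "$size" -le $((1024 * 1024)) ]
}
```

For example, `é` takes two bytes in a UTF-8 file but counts as six once written as `\u00e9`.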

#### Returns

- `BetaClaudeCodeRBACGroupManagedSettings object`

  - `type: "claude_code_rbac_group_managed_settings"`

    Always `claude_code_rbac_group_managed_settings`.

    default: claude_code_rbac_group_managed_settings

  - `created_at: string`

    When the settings document this group uses was first stored, in RFC 3339 format. This can be earlier than when the group got its settings, and it changes if the group gets a different document.

    format: date-time

  - `rbac_group_id: string`

    The RBAC Group's ID, prefixed `rbac_group_`.

  - `rbac_group_status: BetaClaudeCodeRBACGroupStatus`

    Whether the group is still one of the organization's RBAC Groups. Its `type` is `active` if it is, `deleted` if it is not, and `unknown` if that cannot be checked right now. A deleted group stays in `rbac_group_order`, but its settings match no member.

    - `BetaClaudeCodeRBACGroupStatusActive object`

      - `type: "active"`

        Always `active`.

        default: active

    - `BetaClaudeCodeRBACGroupStatusDeleted object`

      - `type: "deleted"`

        Always `deleted`.

        default: deleted

    - `BetaClaudeCodeRBACGroupStatusUnknown object`

      - `type: "unknown"`

        Always `unknown`.

        default: unknown

  - `settings: map[unknown] or null`

    The group's settings document, or `null` if it can no longer be read. Replacing the document makes it readable again.

  - `updated_at: string`

    When this group's settings or its position in the order last changed, in RFC 3339 format. Its position changes whenever the number of groups ahead of it changes.

    format: date-time

#### Errors

Any method can also return the general [HTTP errors](https://platform.claude.com/docs/en/api/errors?sdk=http).

Each code below is the value of `error.details.error_code` in the response body.

- `cmek_feature_unsupported` (HTTP status 400)

  This stored settings document currently cannot be read or replaced. Contact support, or, if you no longer need these settings, delete the group's settings or clear the default.

- `cmek_key_disabled` (HTTP status 400)

  The workspace's customer-managed encryption key is disabled or revoked. Re-enable the key, then retry.

- `rbac_group_order_limit_exceeded` (HTTP status 400)

  The RBAC Group order already contains the maximum number of groups. Delete another group's settings first.

- `request_body_timeout` (HTTP status 400)

  The request body did not finish arriving in time, so no change was made. Send a smaller body, or send it over a faster connection.

- `settings_document_limit_exceeded` (HTTP status 400)

  The organization has reached its limit on settings documents, which counts unused ones. An owner can remove unused documents in claude.ai. Deleting a group's settings or clearing the default settings also frees a document, if nothing else uses it. None of these options works once the organization has also reached its settings history limit.

- `settings_history_limit_exceeded` (HTTP status 400)

  The organization has reached its settings history limit, a cap on stored versions of its settings documents. Nothing in the API or claude.ai lowers the count, so contact support. At this limit, creating or deleting group settings, creating or clearing the default settings, and reordering groups are all refused. Changing the mode still works, unless it would copy the organization settings into a new default.

- `sandbox_egress_restricted` (HTTP status 403)

  The request came from a Claude sandbox with restricted network access, and such sandboxes are not allowed to make this request. Send it from outside the sandbox, or from a sandbox with unrestricted network access.

- `rbac_group_not_found` (HTTP status 404)

  The RBAC Group is not one of the organization's groups.
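
Several of these errors share HTTP status 400, so a client needs `error.details.error_code` to tell them apart. This minimal sketch extracts the code and maps it to a short next step paraphrased from the list above. It assumes `jq` is installed, and both function names are hypothetical.

```bash
# Hypothetical helper: read an error response on stdin and print its error
# code, or nothing if the field is absent. Assumes jq is installed.
error_code() {
  jq -r '.error.details.error_code // empty'
}

# Hypothetical helper: map an error code to a suggested next step.
next_step() {
  case "$1" in
    cmek_feature_unsupported)         echo "contact support, or delete the settings" ;;
    cmek_key_disabled)                echo "re-enable the encryption key, then retry" ;;
    rbac_group_order_limit_exceeded)  echo "delete another group's settings first" ;;
    request_body_timeout)             echo "send a smaller body or use a faster connection" ;;
    settings_document_limit_exceeded) echo "free an unused settings document" ;;
    settings_history_limit_exceeded)  echo "contact support" ;;
    sandbox_egress_restricted)        echo "send the request from outside the sandbox" ;;
    rbac_group_not_found)             echo "check the RBAC Group ID" ;;
    # Any other value falls back to the general HTTP error handling.
    *)                                echo "handle as a general HTTP error" ;;
  esac
}
```

For a response body saved in a hypothetical `response.json`, run `next_step "$(error_code < response.json)"`.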

#### Example

```bash
curl "https://api.anthropic.com/v1/organizations/claude_code/managed_settings/rbac_groups/$RBAC_GROUP_ID" \
    -H 'Content-Type: application/json' \
    -H 'anthropic-version: 2026-10-21' \
    -H 'anthropic-beta: ce-claude-code-managed-settings-2026-10-06' \
    -H "Authorization: Bearer $ANTHROPIC_API_KEY" \
    -d '{
          "settings": {
            "permissions": {
              "deny": [
                "Read(./.env)"
              ]
            }
          }
        }'
```

##### Response (200)

```json
{
  "created_at": "2019-12-27T18:11:19.117Z",
  "rbac_group_id": "rbac_group_012rppKaSVsmTo6NqRDXQXNF",
  "rbac_group_status": {
    "type": "active"
  },
  "settings": {
    "foo": "bar"
  },
  "type": "claude_code_rbac_group_managed_settings",
  "updated_at": "2019-12-27T18:11:19.117Z"
}
```
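
When the settings live in a file, the document has to be wrapped in the `settings` body parameter before it is sent. This minimal sketch does that with the same URL and headers as the request above. It assumes `jq` is installed; the function name and its arguments are hypothetical.

```bash
# Hypothetical helper: upload a settings file for one RBAC Group.
# Usage: upload_group_settings RBAC_GROUP_ID SETTINGS_FILE
# Assumes jq is installed and ANTHROPIC_API_KEY is set.
upload_group_settings() {
  local group_id="$1" file="$2" body
  # Wrap the document as {"settings": ...}; stop if the file is not valid JSON.
  body=$(jq -c '{settings: .}' "$file") || return 1
  # --data-binary @- reads the body from stdin and makes curl send a POST.
  printf '%s' "$body" | curl -sS \
    "https://api.anthropic.com/v1/organizations/claude_code/managed_settings/rbac_groups/$group_id" \
    -H 'Content-Type: application/json' \
    -H 'anthropic-version: 2026-10-21' \
    -H 'anthropic-beta: ce-claude-code-managed-settings-2026-10-06' \
    -H "Authorization: Bearer $ANTHROPIC_API_KEY" \
    --data-binary @-
}
```

Sending the body on standard input avoids passing it as a command-line argument, where a document close to 1 MiB could exceed the operating system's argument length limit.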

### Delete RBAC Group Claude Code Managed Settings

**DELETE** `/v1/organizations/claude_code/managed_settings/rbac_groups/{rbac_group_id}`

Delete an RBAC Group's Claude Code managed settings and remove the group from `rbac_group_order`.

If the group has no settings, the request returns `404` with the error code `rbac_group_managed_settings_not_found`. If you receive that code when retrying a delete that returned `503`, the settings are gone.

**Accepted credentials:** an organization-level Admin API key with the `write:claude_code_managed_settings` scope.

Every request must include the beta header `anthropic-beta: ce-claude-code-managed-settings-2026-10-06`. A request without it, or from an organization not enabled for this beta, returns `404`. The Claude Code Managed Settings API is in beta and is available to Claude Enterprise organizations only.

A write that returns `503` may still have been applied. Retrying it is safe.
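
The retry rules for this endpoint can be sketched as a small loop: retry on `503`, and treat `rbac_group_managed_settings_not_found` as success only after an earlier attempt returned `503`. The function name, the three-attempt limit, and the wait times are assumptions for illustration.

```bash
# Hypothetical helper: delete a group's settings, retrying on 503.
# Assumes ANTHROPIC_API_KEY is set; 3 attempts and linear waits are assumptions.
delete_group_settings() {
  local group_id="$1" saw_503=false attempt response status body
  for attempt in 1 2 3; do
    # -w appends the HTTP status code as the last line of the output.
    response=$(curl -sS -w '\n%{http_code}' -X DELETE \
      "https://api.anthropic.com/v1/organizations/claude_code/managed_settings/rbac_groups/$group_id" \
      -H 'anthropic-version: 2026-10-21' \
      -H 'anthropic-beta: ce-claude-code-managed-settings-2026-10-06' \
      -H "Authorization: Bearer $ANTHROPIC_API_KEY") || return 1
    status=$(printf '%s\n' "$response" | tail -n 1)
    body=$(printf '%s\n' "$response" | sed '$d')

    if [ "$status" = 200 ]; then
      echo "deleted"
      return 0
    elif [ "$status" = 503 ]; then
      # The delete may have been applied; remember that and try again.
      saw_503=true
      sleep "$attempt"
    elif [ "$status" = 404 ] && [ "$saw_503" = true ] &&
      printf '%s' "$body" | grep -q '"rbac_group_managed_settings_not_found"'; then
      # After an earlier 503, this code means the settings are gone.
      echo "deleted"
      return 0
    else
      printf '%s\n' "$body" >&2
      return 1
    fi
  done
  echo "still returning 503; the outcome is unknown" >&2
  return 1
}
```

Checking the error code matters because a missing beta header also returns `404`.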

#### Path parameters

- `rbac_group_id: string`

  The RBAC Group's ID, prefixed `rbac_group_`.

#### Headers

- `"anthropic-version": optional string`

  The version of the Claude API you want to use.

  Read more about versioning and our version history [here](https://platform.claude.com/docs/en/api/versioning?sdk=http).

- `"anthropic-beta": array of AnthropicBeta`

  This endpoint is in beta: requests must send `ce-claude-code-managed-settings-2026-10-06` in this header.

  - `string`

  - `"computer-use-2024-10-22"`

  - `"computer-use-2025-01-24"`

  - `"output-128k-2025-02-19"`

  - `"mcp-client-2025-04-04"`

  - `"mcp-client-2025-11-20"`

  - `"dev-full-thinking-2025-05-14"`

  - `"interleaved-thinking-2025-05-14"`

  - `"code-execution-2025-05-22"`

  - `"context-1m-2025-08-07"`

  - `"context-management-2025-06-27"`

  - `"model-context-window-exceeded-2025-08-26"`

  - `"fast-mode-2026-02-01"`

  - `"output-300k-2026-03-24"`

  - `"user-profiles-2026-03-24"`

  - `"user-profiles-2026-08-18"`

  - `"user-profiles-2026-09-04"`

  - `"advisor-tool-2026-03-01"`

  - `"managed-agents-2026-04-01"`

  - `"dreaming-2026-04-21"`

  - `"thinking-token-count-2026-05-13"`

  - `"server-side-fallback-2026-06-01"`

  - `"server-side-fallback-2026-07-01"`

  - `"fallback-credit-2026-06-01"`

  - `"fallback-credit-2026-07-01"`

  - `"agent-memory-2026-07-22"`

  - `"mid-conversation-tool-changes-2026-07-01"`

  - `"compact-2026-01-12"`

  - `"computer-use-2025-11-24"`

  - `"mcp-tunnels-2026-06-22"`

  - `"structured-outputs-2025-11-13"`

  - `"task-budgets-2026-03-13"`

  - `"thinking-display-updates-2026-08-18"`

  - `"mid-conversation-output-config-2026-07-01"`

  - `"thinking-binding-controls-2026-08-01"`

  - `"mid-conversation-system-clear-at-2026-08-21"`

  - `"compact-2026-09-04"`

  - `"inline-tools-2026-09-15"`

  - `"mcp-client-2026-09-15"`

  - `"ce-plugins-2026-09-01"`

  - `"spend-limit-reads-2026-09-26"`

  - `"telemetry-destinations-2026-08-11"`

  - `"webhooks-2026-10-07"`

  - `"admin-user-sign-out-2026-10-08"`

  - `"message-threads-2026-08-12"`

  - `"analytics-usage-cost-2026-08-24"`

  - `"experimental-claude-tag-2026-10-21"`

  - `"admin-ip-allowlist-2026-10-22"`

  - `"ce-claude-code-managed-settings-2026-10-06"`

  - `"ce-connectors-2026-09-16"`

  - `"ce-project-tags-2026-10-09"`

  - `"efs-2026-10-01"`

  - `"google-managed-data-controls-2026-09-01"`

  - `"mcp-client-2026-11-21"`

  - `"platform-efs-attestation-2026-11-05"`

  - `"resumption-2026-10-08"`

  - `"thinking-display-titles-2026-12-01"`

  - `"user-profiles-billing-2026-10-01"`

#### Returns

- `BetaDeletedClaudeCodeRBACGroupManagedSettings object`

  - `type: "claude_code_rbac_group_managed_settings_deleted"`

    Always `claude_code_rbac_group_managed_settings_deleted`.

    default: claude_code_rbac_group_managed_settings_deleted

  - `rbac_group_id: string`

    The RBAC Group's ID, prefixed `rbac_group_`.

#### Errors

Any method can also return the general [HTTP errors](https://platform.claude.com/docs/en/api/errors?sdk=http).

Each code below is the value of `error.details.error_code` in the response body.

- `cmek_key_disabled` (HTTP status 400)

  The workspace's customer-managed encryption key is disabled or revoked. Re-enable the key, then retry.

- `settings_history_limit_exceeded` (HTTP status 400)

  The organization has reached its settings history limit, a cap on stored versions of its settings documents. Nothing in the API or claude.ai lowers the count, so contact support. At this limit, creating or deleting group settings, creating or clearing the default settings, and reordering groups are all refused. Changing the mode still works, unless it would copy the organization settings into a new default.

- `sandbox_egress_restricted` (HTTP status 403)

  The request came from a Claude sandbox with restricted network access, and such sandboxes are not allowed to make this request. Send it from outside the sandbox, or from a sandbox with unrestricted network access.

- `rbac_group_managed_settings_not_found` (HTTP status 404)

  This RBAC Group has no Claude Code managed settings.

#### Example

```bash
curl "https://api.anthropic.com/v1/organizations/claude_code/managed_settings/rbac_groups/$RBAC_GROUP_ID" \
    -X DELETE \
    -H 'anthropic-version: 2026-10-21' \
    -H 'anthropic-beta: ce-claude-code-managed-settings-2026-10-06' \
    -H "Authorization: Bearer $ANTHROPIC_API_KEY"
```

##### Response (200)

```json
{
  "rbac_group_id": "rbac_group_012rppKaSVsmTo6NqRDXQXNF",
  "type": "claude_code_rbac_group_managed_settings_deleted"
}
```

## Claude Code › Managed Settings › RBAC Group Default

### Get RBAC Group Default Claude Code Managed Settings

**GET** `/v1/organizations/claude_code/managed_settings/rbac_group_default`

Retrieve the default Claude Code managed settings. In `rbac_groups` mode, members who belong to no RBAC Group in `rbac_group_order` receive these settings.

**Accepted credentials:** an organization-level Admin API key with the `read:claude_code_managed_settings` scope.

Every request must include the beta header `anthropic-beta: ce-claude-code-managed-settings-2026-10-06`. A request without it, or from an organization not enabled for this beta, returns `404`. The Claude Code Managed Settings API is in beta and is available to Claude Enterprise organizations only.
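
The rule for who receives the default settings can be sketched as a membership check. This assumes the organization is in `rbac_groups` mode and that you have already collected the group IDs from `rbac_group_order` into a space-separated string; that representation, the function name, and the sample IDs are hypothetical.

```bash
# Hypothetical helper: succeed if a member would receive the default settings.
# Usage: receives_default "ORDERED_GROUP_IDS" [MEMBER_GROUP_ID...]
# Assumes rbac_groups mode and a space-separated list of ordered group IDs.
receives_default() {
  local order="$1" group
  shift
  for group in "$@"; do
    # Surrounding spaces make the pattern match whole IDs only.
    case " $order " in
      *" $group "*) return 1 ;;
    esac
  done
  return 0
}
```

For example, `receives_default "rbac_group_a rbac_group_b" rbac_group_c` succeeds, because the member's only group is not in the order.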

#### Headers

- `"anthropic-version": optional string`

  The version of the Claude API you want to use.

  Read more about versioning and our version history [here](https://platform.claude.com/docs/en/api/versioning?sdk=http).

- `"anthropic-beta": array of AnthropicBeta`

  This endpoint is in beta: requests must send `ce-claude-code-managed-settings-2026-10-06` in this header.

  - `string`

  - `"computer-use-2024-10-22"`

  - `"computer-use-2025-01-24"`

  - `"output-128k-2025-02-19"`

  - `"mcp-client-2025-04-04"`

  - `"mcp-client-2025-11-20"`

  - `"dev-full-thinking-2025-05-14"`

  - `"interleaved-thinking-2025-05-14"`

  - `"code-execution-2025-05-22"`

  - `"context-1m-2025-08-07"`

  - `"context-management-2025-06-27"`

  - `"model-context-window-exceeded-2025-08-26"`

  - `"fast-mode-2026-02-01"`

  - `"output-300k-2026-03-24"`

  - `"user-profiles-2026-03-24"`

  - `"user-profiles-2026-08-18"`

  - `"user-profiles-2026-09-04"`

  - `"advisor-tool-2026-03-01"`

  - `"managed-agents-2026-04-01"`

  - `"dreaming-2026-04-21"`

  - `"thinking-token-count-2026-05-13"`

  - `"server-side-fallback-2026-06-01"`

  - `"server-side-fallback-2026-07-01"`

  - `"fallback-credit-2026-06-01"`

  - `"fallback-credit-2026-07-01"`

  - `"agent-memory-2026-07-22"`

  - `"mid-conversation-tool-changes-2026-07-01"`

  - `"compact-2026-01-12"`

  - `"computer-use-2025-11-24"`

  - `"mcp-tunnels-2026-06-22"`

  - `"structured-outputs-2025-11-13"`

  - `"task-budgets-2026-03-13"`

  - `"thinking-display-updates-2026-08-18"`

  - `"mid-conversation-output-config-2026-07-01"`

  - `"thinking-binding-controls-2026-08-01"`

  - `"mid-conversation-system-clear-at-2026-08-21"`

  - `"compact-2026-09-04"`

  - `"inline-tools-2026-09-15"`

  - `"mcp-client-2026-09-15"`

  - `"ce-plugins-2026-09-01"`

  - `"spend-limit-reads-2026-09-26"`

  - `"telemetry-destinations-2026-08-11"`

  - `"webhooks-2026-10-07"`

  - `"admin-user-sign-out-2026-10-08"`

  - `"message-threads-2026-08-12"`

  - `"analytics-usage-cost-2026-08-24"`

  - `"experimental-claude-tag-2026-10-21"`

  - `"admin-ip-allowlist-2026-10-22"`

  - `"ce-claude-code-managed-settings-2026-10-06"`

  - `"ce-connectors-2026-09-16"`

  - `"ce-project-tags-2026-10-09"`

  - `"efs-2026-10-01"`

  - `"google-managed-data-controls-2026-09-01"`

  - `"mcp-client-2026-11-21"`

  - `"platform-efs-attestation-2026-11-05"`

  - `"resumption-2026-10-08"`

  - `"thinking-display-titles-2026-12-01"`

  - `"user-profiles-billing-2026-10-01"`

#### Returns

- `BetaClaudeCodeRBACGroupDefaultManagedSettings object`

  - `type: "claude_code_rbac_group_default_managed_settings"`

    Always `claude_code_rbac_group_default_managed_settings`.

    default: claude_code_rbac_group_default_managed_settings

  - `settings: map[unknown] or null`

    The default settings document, or `null` if no default settings are set or the document can no longer be read. To tell these cases apart, check `updated_at`, which is `null` only when no default settings are set. An unreadable document stays `null` until it is replaced.

  - `updated_at: string or null`

    When the default settings last changed, in RFC 3339 format, or `null` if none are set.

    format: date-time
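
A `null` value in `settings` has two possible meanings, and `updated_at` separates them. This minimal sketch reads the response on standard input and prints which state applies. It assumes `jq` is installed; the function name and state labels are hypothetical.

```bash
# Hypothetical helper: classify the default settings response read from stdin.
# Assumes jq is installed.
default_settings_state() {
  # settings present                     -> "set"
  # settings null, updated_at null       -> "not set"
  # settings null, updated_at not null   -> "unreadable"
  jq -r '
    if .settings != null then "set"
    elif .updated_at == null then "not set"
    else "unreadable"
    end'
}
```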

#### Errors

Any method can also return the general [HTTP errors](https://platform.claude.com/docs/en/api/errors?sdk=http).

Each code below is the value of `error.details.error_code` in the response body.

- `cmek_feature_unsupported` (HTTP status 400)

  This stored settings document currently cannot be read or replaced. Contact support, or, if you no longer need these settings, delete the group's settings or clear the default.

- `cmek_key_disabled` (HTTP status 400)

  The workspace's customer-managed encryption key is disabled or revoked. Re-enable the key, then retry.

#### Example

```bash
curl https://api.anthropic.com/v1/organizations/claude_code/managed_settings/rbac_group_default \
    -H 'anthropic-version: 2026-10-21' \
    -H 'anthropic-beta: ce-claude-code-managed-settings-2026-10-06' \
    -H "Authorization: Bearer $ANTHROPIC_API_KEY"
```

##### Response (200)

```json
{
  "settings": {
    "foo": "bar"
  },
  "type": "claude_code_rbac_group_default_managed_settings",
  "updated_at": "2019-12-27T18:11:19.117Z"
}
```

### Update RBAC Group Default Claude Code Managed Settings

**POST** `/v1/organizations/claude_code/managed_settings/rbac_group_default`

Set or replace the default Claude Code managed settings, or clear them with `null`.

**Accepted credentials:** an organization-level Admin API key with the `write:claude_code_managed_settings` scope.

Every request must include the beta header `anthropic-beta: ce-claude-code-managed-settings-2026-10-06`. A request without it, or from an organization not enabled for this beta, returns `404`. The Claude Code Managed Settings API is in beta and is available to Claude Enterprise organizations only.

A write that returns `503` may still have been applied. Retrying it is safe.
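
A minimal sketch of that retry follows: resend the same body while the API returns `503`, and stop on any other status. The function name, the request body file, the three-attempt limit, and the wait times are assumptions for illustration.

```bash
# Hypothetical helper: POST a request body file, retrying only on 503.
# The file must hold the full body, for example {"settings": {...}}.
# Assumes ANTHROPIC_API_KEY is set; 3 attempts and linear waits are assumptions.
post_default_settings() {
  local body_file="$1" attempt response status
  for attempt in 1 2 3; do
    # -w appends the HTTP status code as the last line of the output.
    response=$(curl -sS -w '\n%{http_code}' \
      https://api.anthropic.com/v1/organizations/claude_code/managed_settings/rbac_group_default \
      -H 'Content-Type: application/json' \
      -H 'anthropic-version: 2026-10-21' \
      -H 'anthropic-beta: ce-claude-code-managed-settings-2026-10-06' \
      -H "Authorization: Bearer $ANTHROPIC_API_KEY" \
      --data-binary "@$body_file") || return 1
    status=$(printf '%s\n' "$response" | tail -n 1)

    if [ "$status" != 503 ]; then
      # Print the body without the status line; succeed only on 200.
      printf '%s\n' "$response" | sed '$d'
      if [ "$status" = 200 ]; then return 0; else return 1; fi
    fi
    sleep "$attempt"
  done
  echo "still returning 503; the write may or may not have been applied" >&2
  return 1
}
```

Because the request replaces the whole document, resending the same body asks for the same end state whether or not the first attempt was applied.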

#### Headers

- `"anthropic-version": optional string`

  The version of the Claude API you want to use.

  Read more about versioning and our version history [here](https://platform.claude.com/docs/en/api/versioning?sdk=http).

- `"anthropic-beta": array of AnthropicBeta`

  This endpoint is in beta: requests must send `ce-claude-code-managed-settings-2026-10-06` in this header.

  - `string`

  - `"computer-use-2024-10-22"`

  - `"computer-use-2025-01-24"`

  - `"output-128k-2025-02-19"`

  - `"mcp-client-2025-04-04"`

  - `"mcp-client-2025-11-20"`

  - `"dev-full-thinking-2025-05-14"`

  - `"interleaved-thinking-2025-05-14"`

  - `"code-execution-2025-05-22"`

  - `"context-1m-2025-08-07"`

  - `"context-management-2025-06-27"`

  - `"model-context-window-exceeded-2025-08-26"`

  - `"fast-mode-2026-02-01"`

  - `"output-300k-2026-03-24"`

  - `"user-profiles-2026-03-24"`

  - `"user-profiles-2026-08-18"`

  - `"user-profiles-2026-09-04"`

  - `"advisor-tool-2026-03-01"`

  - `"managed-agents-2026-04-01"`

  - `"dreaming-2026-04-21"`

  - `"thinking-token-count-2026-05-13"`

  - `"server-side-fallback-2026-06-01"`

  - `"server-side-fallback-2026-07-01"`

  - `"fallback-credit-2026-06-01"`

  - `"fallback-credit-2026-07-01"`

  - `"agent-memory-2026-07-22"`

  - `"mid-conversation-tool-changes-2026-07-01"`

  - `"compact-2026-01-12"`

  - `"computer-use-2025-11-24"`

  - `"mcp-tunnels-2026-06-22"`

  - `"structured-outputs-2025-11-13"`

  - `"task-budgets-2026-03-13"`

  - `"thinking-display-updates-2026-08-18"`

  - `"mid-conversation-output-config-2026-07-01"`

  - `"thinking-binding-controls-2026-08-01"`

  - `"mid-conversation-system-clear-at-2026-08-21"`

  - `"compact-2026-09-04"`

  - `"inline-tools-2026-09-15"`

  - `"mcp-client-2026-09-15"`

  - `"ce-plugins-2026-09-01"`

  - `"spend-limit-reads-2026-09-26"`

  - `"telemetry-destinations-2026-08-11"`

  - `"webhooks-2026-10-07"`

  - `"admin-user-sign-out-2026-10-08"`

  - `"message-threads-2026-08-12"`

  - `"analytics-usage-cost-2026-08-24"`

  - `"experimental-claude-tag-2026-10-21"`

  - `"admin-ip-allowlist-2026-10-22"`

  - `"ce-claude-code-managed-settings-2026-10-06"`

  - `"ce-connectors-2026-09-16"`

  - `"ce-project-tags-2026-10-09"`

  - `"efs-2026-10-01"`

  - `"google-managed-data-controls-2026-09-01"`

  - `"mcp-client-2026-11-21"`

  - `"platform-efs-attestation-2026-11-05"`

  - `"resumption-2026-10-08"`

  - `"thinking-display-titles-2026-12-01"`

  - `"user-profiles-billing-2026-10-01"`

#### Body parameters

- `settings: map[unknown] or null`

  The complete settings document: a JSON object of Claude Code managed settings. It replaces any stored document. Send `null` to clear the default settings instead. The document can be at most 1 MiB, measured as compact JSON with non-ASCII characters written as Unicode escapes.
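
Clearing the default uses the same `POST` request with `settings` set to `null`. This minimal sketch wraps that request in a function whose name is hypothetical.

```bash
# Hypothetical helper: clear the default settings.
# Assumes ANTHROPIC_API_KEY is set; -d makes curl send a POST.
clear_default_settings() {
  curl -sS https://api.anthropic.com/v1/organizations/claude_code/managed_settings/rbac_group_default \
    -H 'Content-Type: application/json' \
    -H 'anthropic-version: 2026-10-21' \
    -H 'anthropic-beta: ce-claude-code-managed-settings-2026-10-06' \
    -H "Authorization: Bearer $ANTHROPIC_API_KEY" \
    -d '{"settings": null}'
}
```

With no default settings set, both `settings` and `updated_at` should be `null` in the response.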

#### Returns

- `BetaClaudeCodeRBACGroupDefaultManagedSettings object`

  - `type: "claude_code_rbac_group_default_managed_settings"`

    Always `claude_code_rbac_group_default_managed_settings`.

    default: claude_code_rbac_group_default_managed_settings

  - `settings: map[unknown] or null`

    The default settings document, or `null` if no default settings are set or the document can no longer be read. To tell these cases apart, check `updated_at`, which is `null` only when no default settings are set. An unreadable document stays `null` until it is replaced.

  - `updated_at: string or null`

    When the default settings last changed, in RFC 3339 format, or `null` if none are set.

    format: date-time

#### Errors

Any method can also return the general [HTTP errors](https://platform.claude.com/docs/en/api/errors?sdk=http).

Each code below is the value of `error.details.error_code` in the response body.

- `cmek_feature_unsupported` (HTTP status 400)

  This stored settings document currently cannot be read or replaced. Contact support, or, if you no longer need these settings, delete the group's settings or clear the default.

- `cmek_key_disabled` (HTTP status 400)

  The workspace's customer-managed encryption key is disabled or revoked. Re-enable the key, then retry.

- `request_body_timeout` (HTTP status 400)

  The request body did not finish arriving in time, so no change was made. Send a smaller body, or send it over a faster connection.

- `settings_document_limit_exceeded` (HTTP status 400)

  The organization has reached its limit on settings documents, which counts unused ones. An owner can remove unused documents in claude.ai. Deleting a group's settings or clearing the default settings also frees a document, if nothing else uses it. None of these options works once the organization has also reached its settings history limit.

- `settings_history_limit_exceeded` (HTTP status 400)

  The organization has reached its settings history limit, a cap on stored versions of its settings documents. Nothing in the API or claude.ai lowers the count, so contact support. At this limit, creating or deleting group settings, creating or clearing the default settings, and reordering groups are all refused. Changing the mode still works, unless it would copy the organization settings into a new default.

- `sandbox_egress_restricted` (HTTP status 403)

  The request came from a Claude sandbox with restricted network access, and such sandboxes are not allowed to make this request. Send it from outside the sandbox, or from a sandbox with unrestricted network access.

#### Example

```bash
curl https://api.anthropic.com/v1/organizations/claude_code/managed_settings/rbac_group_default \
    -H 'Content-Type: application/json' \
    -H 'anthropic-version: 2026-10-21' \
    -H 'anthropic-beta: ce-claude-code-managed-settings-2026-10-06' \
    -H "Authorization: Bearer $ANTHROPIC_API_KEY" \
    -d '{
          "settings": {
            "permissions": {
              "deny": [
                "Read(./.env)"
              ]
            }
          }
        }'
```

##### Response (200)

```json
{
  "settings": {
    "foo": "bar"
  },
  "type": "claude_code_rbac_group_default_managed_settings",
  "updated_at": "2019-12-27T18:11:19.117Z"
}
```
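
Because the request replaces the whole document, changing a single setting means reading the current default, editing it, and sending the result back. This minimal sketch adds one entry to `permissions.deny` that way. It assumes `jq` is installed; the function name and the sample rule are hypothetical.

```bash
# Hypothetical helper: add one rule to permissions.deny in the default settings.
# Assumes jq is installed and ANTHROPIC_API_KEY is set.
add_default_deny_rule() {
  local rule="$1" current body
  local url="https://api.anthropic.com/v1/organizations/claude_code/managed_settings/rbac_group_default"

  # Read the current default; --fail makes HTTP errors return a nonzero status.
  current=$(curl -sS --fail "$url" \
    -H 'anthropic-version: 2026-10-21' \
    -H 'anthropic-beta: ce-claude-code-managed-settings-2026-10-06' \
    -H "Authorization: Bearer $ANTHROPIC_API_KEY") || return 1

  # Stop if the stored document is unreadable. Otherwise start from the current
  # settings (or {}), drop any copy of the rule, and append it once.
  body=$(printf '%s' "$current" | jq -c --arg rule "$rule" '
    if .settings == null and .updated_at != null then
      error("default settings are unreadable")
    else
      {settings: ((.settings // {})
        | .permissions.deny = ((.permissions.deny // []) - [$rule] + [$rule]))}
    end') || return 1

  # Send the edited document back as a full replacement.
  printf '%s' "$body" | curl -sS --fail "$url" \
    -H 'Content-Type: application/json' \
    -H 'anthropic-version: 2026-10-21' \
    -H 'anthropic-beta: ce-claude-code-managed-settings-2026-10-06' \
    -H "Authorization: Bearer $ANTHROPIC_API_KEY" \
    --data-binary @-
}
```

For example, `add_default_deny_rule 'Read(./secrets/**)'`. The read and the write are separate requests, so a change made by someone else between them would be overwritten.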