---
title: Claude Tag
url: https://platform.claude.com/docs/en/api/beta/organization/claude_tag
---

# Claude Tag

## Domain types

### Beta API Key Scope Missing Error Details

- `BetaAPIKeyScopeMissingErrorDetails object`

  - `error_code: "api_key_scope_missing"`

### Beta Bundle Attachment Not Supported Error Details

- `BetaBundleAttachmentNotSupportedErrorDetails object`

  - `error_code: "bundle_attachment_not_supported"`

### Beta Bundle Limit Exceeded Error Details

- `BetaBundleLimitExceededErrorDetails object`

  - `error_code: "bundle_limit_exceeded"`

### Beta Bundle On Call Error Details

- `BetaBundleOnCallErrorDetails object`

  - `error_code: "bundle_on_call"`

### Beta Claude Tag Credentials Not Enabled Error Details

- `BetaClaudeTagCredentialsNotEnabledErrorDetails object`

  - `error_code: "claude_tag_credentials_not_enabled"`

### Beta Claude Tag Default Setting Source

- `BetaClaudeTagDefaultSettingSource object`

  No settings level sets a value, and the built-in default applies.

  - `type: "default"`

### Beta Claude Tag Guest Policy

- `BetaClaudeTagGuestPolicy = BetaClaudeTagGuestPolicyAllow or BetaClaudeTagGuestPolicyRestrict or BetaClaudeTagGuestPolicyChannelOnly`

  What Claude does in a channel while a Slack guest is in it. The policy applies to everyone in the channel and has no effect in a channel without Slack guests. More types can be added.

  - `BetaClaudeTagGuestPolicyAllow object`

    Claude answers in the channel.

    - `type: "allow"`

  - `BetaClaudeTagGuestPolicyRestrict object`

    Claude does not answer in the channel.

    - `type: "restrict"`

  - `BetaClaudeTagGuestPolicyChannelOnly object`

    Claude answers with only the Bundles attached to the channel itself.

    - `type: "channel_only"`
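
A client reading this union might branch on `type` and keep a fallback, since more types can be added. This is a minimal sketch: the `guest_behavior` helper and its return labels are hypothetical and are not part of the API.

```python
# Hypothetical labels for illustration; they are not API values.
BEHAVIOR_BY_TYPE = {
    "allow": "answers",
    "restrict": "does not answer",
    "channel_only": "answers with channel Bundles only",
}


def guest_behavior(guest_policy: dict, guest_present: bool) -> str:
    """Hypothetical helper: summarize the effect of a guest policy."""
    if not guest_present:
        # The policy has no effect in a channel without Slack guests.
        return "policy has no effect"
    # Fall back instead of failing when a newer type appears.
    return BEHAVIOR_BY_TYPE.get(guest_policy["type"], "unknown policy")
```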

### Beta Claude Tag Guest Policy Allow

- `BetaClaudeTagGuestPolicyAllow object`

  Claude answers in the channel.

  - `type: "allow"`

### Beta Claude Tag Guest Policy Channel Only

- `BetaClaudeTagGuestPolicyChannelOnly object`

  Claude answers with only the Bundles attached to the channel itself.

  - `type: "channel_only"`

### Beta Claude Tag Guest Policy Restrict

- `BetaClaudeTagGuestPolicyRestrict object`

  Claude does not answer in the channel.

  - `type: "restrict"`

### Beta Claude Tag Reply Mode

- `BetaClaudeTagReplyMode = BetaClaudeTagReplyModeAutomatic or BetaClaudeTagReplyModeMentionOnly or BetaClaudeTagReplyModeAlwaysAwake or BetaClaudeTagReplyModeThread`

  How Claude takes part in a Slack channel. Only a channel stores one. More types can be added.

  - `BetaClaudeTagReplyModeAutomatic object`

    Claude reads along and joins in when it can help, and pauses on its own in quiet or busy channels.

    - `type: "automatic"`

  - `BetaClaudeTagReplyModeMentionOnly object`

    Claude replies only when it is @-mentioned.

    - `type: "mention_only"`

  - `BetaClaudeTagReplyModeAlwaysAwake object`

    Like `automatic`, but Claude never pauses on its own. Available where it is enabled for the channel.

    - `type: "always_awake"`

  - `BetaClaudeTagReplyModeThread object`

    Every new top-level message in the channel gets its own reply from Claude, in a thread under it. Available where it is enabled for the channel, and only once Claude has been used in the channel.

    - `type: "thread"`
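
The availability conditions above can be sketched as a client-side check. The `mode_available` helper and its inputs (`enabled_for_channel`, `claude_used`) are hypothetical, and the sketch assumes the caller already knows those facts about the channel.

```python
def mode_available(
    mode_type: str, enabled_for_channel: set[str], claude_used: bool
) -> bool:
    """Hypothetical helper: can this reply mode be chosen for the channel?"""
    if mode_type in ("automatic", "mention_only"):
        # No availability condition is listed for them.
        return True
    if mode_type == "always_awake":
        return mode_type in enabled_for_channel
    if mode_type == "thread":
        # Needs both: enabled for the channel, and Claude already used there.
        return mode_type in enabled_for_channel and claude_used
    # Assumption: treat a type this client does not know as unavailable.
    return False
```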

### Beta Claude Tag Reply Mode Always Awake

- `BetaClaudeTagReplyModeAlwaysAwake object`

  Like `automatic`, but Claude never pauses on its own. Available where it is enabled for the channel.

  - `type: "always_awake"`

### Beta Claude Tag Reply Mode Automatic

- `BetaClaudeTagReplyModeAutomatic object`

  Claude reads along and joins in when it can help, and pauses on its own in quiet or busy channels.

  - `type: "automatic"`

### Beta Claude Tag Reply Mode Mention Only

- `BetaClaudeTagReplyModeMentionOnly object`

  Claude replies only when it is @-mentioned.

  - `type: "mention_only"`

### Beta Claude Tag Reply Mode Thread

- `BetaClaudeTagReplyModeThread object`

  Every new top-level message in the channel gets its own reply from Claude, in a thread under it. Available where it is enabled for the channel, and only once Claude has been used in the channel.

  - `type: "thread"`

### Beta Claude Tag Setting Source

- `BetaClaudeTagSettingSource = BetaClaudeTagSlackChannelSettingSource or BetaClaudeTagSlackWorkspaceSettingSource or BetaClaudeTagSlackParentChannelSettingSource or 3 more`

  The settings level a value comes from. More types can be added.

  - `BetaClaudeTagSlackChannelSettingSource object`

    The value comes from the addressed Slack channel itself.

    - `type: "slack_channel"`

    - `slack_channel_id: string`

      The channel's identifier, starting with `slch_`.

  - `BetaClaudeTagSlackWorkspaceSettingSource object`

    The value comes from a Slack workspace of the organization.

    - `type: "slack_workspace"`

    - `slack_workspace_id: string`

      The workspace's identifier, starting with `slws_`.

  - `BetaClaudeTagSlackParentChannelSettingSource object`

    The value comes from the channel that a code channel was started from. A parent channel contributes `instructions` and `environment_id` only.

    - `type: "slack_parent_channel"`

    - `slack_channel_id: string`

      The parent channel's identifier, starting with `slch_`.

  - `BetaClaudeTagSlackDefaultSettingSource object`

    The value comes from the organization's Slack defaults, which have no identifier.

    - `type: "slack_default"`

  - `BetaClaudeTagDefaultSettingSource object`

    No settings level sets a value, and the built-in default applies.

    - `type: "default"`

  - `BetaClaudeTagSlackGridChannelSettingSource object`

    The value comes from the addressed channel as it is set up under another workspace of its Enterprise Grid: a channel shared across the Grid keeps one Slack channel identifier in every workspace that sees it.

    - `type: "slack_grid_channel"`

    - `slack: BetaClaudeTagSlackChannelIdentifiers`

      Slack's own identifiers for the channel under that other workspace.

      - `channel_id: string`

        Slack's identifier for the channel, starting with `C` or `G`, such as `C0456EFGH`.

        minLength: 2, maxLength: 32

      - `workspace_id: string`

        Slack's identifier for the workspace the channel is in, starting with `T`, such as `T0123ABCD`.

        minLength: 2, maxLength: 32
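
Source types differ in the identifier field they carry, and some carry none, so a client typically reads `type` before any other field. A minimal sketch, in which `describe_source` and the wording it returns are hypothetical:

```python
def describe_source(source: dict) -> str:
    """Hypothetical helper: render a setting source as a short label."""
    kind = source["type"]
    if kind == "slack_channel":
        return f"channel {source['slack_channel_id']}"
    if kind == "slack_parent_channel":
        return f"parent channel {source['slack_channel_id']}"
    if kind == "slack_workspace":
        return f"workspace {source['slack_workspace_id']}"
    if kind == "slack_grid_channel":
        # This type carries Slack's own identifiers, nested under "slack".
        slack = source["slack"]
        return f"grid channel {slack['channel_id']} in {slack['workspace_id']}"
    if kind == "slack_default":
        return "organization Slack defaults"
    if kind == "default":
        return "built-in default"
    # More types can be added, so keep a fallback.
    return f"unknown source ({kind})"
```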

### Beta Claude Tag Setting Sources

- `BetaClaudeTagSettingSources object`

  For each setting, the settings level that its value in `settings` comes from. Without `include_inherited`, a setting that the channel or workspace stores has a source naming that channel or workspace, and a setting it does not store has null (or an empty list for `instructions`). With `include_inherited=true`, no member is null: a value that no settings level sets has the source `default`.

  - `enabled: BetaClaudeTagSettingSource or null`

    The settings level `enabled` comes from.

    - `BetaClaudeTagSlackChannelSettingSource object`

      The value comes from the addressed Slack channel itself.

      - `type: "slack_channel"`

      - `slack_channel_id: string`

        The channel's identifier, starting with `slch_`.

    - `BetaClaudeTagSlackWorkspaceSettingSource object`

      The value comes from a Slack workspace of the organization.

      - `type: "slack_workspace"`

      - `slack_workspace_id: string`

        The workspace's identifier, starting with `slws_`.

    - `BetaClaudeTagSlackParentChannelSettingSource object`

      The value comes from the channel that a code channel was started from. A parent channel contributes `instructions` and `environment_id` only.

      - `type: "slack_parent_channel"`

      - `slack_channel_id: string`

        The parent channel's identifier, starting with `slch_`.

    - `BetaClaudeTagSlackDefaultSettingSource object`

      The value comes from the organization's Slack defaults, which have no identifier.

      - `type: "slack_default"`

    - `BetaClaudeTagDefaultSettingSource object`

      No settings level sets a value, and the built-in default applies.

      - `type: "default"`

    - `BetaClaudeTagSlackGridChannelSettingSource object`

      The value comes from the addressed channel as it is set up under another workspace of its Enterprise Grid: a channel shared across the Grid keeps one Slack channel identifier in every workspace that sees it.

      - `type: "slack_grid_channel"`

      - `slack: BetaClaudeTagSlackChannelIdentifiers`

        Slack's own identifiers for the channel under that other workspace.

        - `channel_id: string`

          Slack's identifier for the channel, starting with `C` or `G`, such as `C0456EFGH`.

          minLength: 2, maxLength: 32

        - `workspace_id: string`

          Slack's identifier for the workspace the channel is in, starting with `T`, such as `T0123ABCD`.

          minLength: 2, maxLength: 32

  - `environment_id: BetaClaudeTagSettingSource or null`

    The settings level `environment_id` comes from.

  - `guest_policy: BetaClaudeTagSettingSource or null`

    The settings level `guest_policy` comes from.

  - `instructions: array of BetaClaudeTagSettingSource`

    Every settings level that contributes text to `instructions`, broadest first, in the order their text is joined. Empty when none does.

    - `BetaClaudeTagSlackChannelSettingSource object`

      The value comes from the addressed Slack channel itself.

    - `BetaClaudeTagSlackWorkspaceSettingSource object`

      The value comes from a Slack workspace of the organization.

    - `BetaClaudeTagSlackParentChannelSettingSource object`

      The value comes from the channel that a code channel was started from. A parent channel contributes `instructions` and `environment_id` only.

    - `BetaClaudeTagSlackDefaultSettingSource object`

      The value comes from the organization's Slack defaults, which have no identifier.

    - `BetaClaudeTagDefaultSettingSource object`

      No settings level sets a value, and the built-in default applies.

    - `BetaClaudeTagSlackGridChannelSettingSource object`

      The value comes from the addressed channel as it is set up under another workspace of its Enterprise Grid: a channel shared across the Grid keeps one Slack channel identifier in every workspace that sees it.

  - `model: BetaClaudeTagSettingSource or null`

    The settings level `model` comes from.

  - `reply_mode: BetaClaudeTagSettingSource or null`

    The settings level `reply_mode` comes from: the channel, when it stores one. With `include_inherited=true` and no stored mode, the source is `default`.
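
One use of this object is telling which settings the addressed channel stores itself. The sketch below assumes the object has been parsed into a dict; `stored_on_channel` is a hypothetical helper.

```python
def stored_on_channel(sources: dict) -> set[str]:
    """Hypothetical helper: names of settings the channel itself stores."""
    stored = set()
    for name, source in sources.items():
        # "instructions" holds a list of sources; the others hold one or None.
        entries = source if isinstance(source, list) else [source]
        if any(e is not None and e["type"] == "slack_channel" for e in entries):
            stored.add(name)
    return stored
```

Because the check looks only for the `slack_channel` type, it should work with or without `include_inherited`.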

### Beta Claude Tag Settings

- `BetaClaudeTagSettings object`

  Claude Tag settings. Without `include_inherited`, a null setting is not set on this settings level and is inherited. With it, `enabled` and `guest_policy` are never null; `instructions`, `model` and `environment_id` are null when no settings level sets them; and `reply_mode` is null unless the channel itself stores one.

  - `enabled: boolean or null`

    Whether Claude is on. The nearest settings level that sets it decides.

  - `environment_id: string or null`

    The environment Claude's sessions run in, starting with `env_`, or the identifier of a self-hosted runner pool, starting with `ccpool_`. The nearest settings level that sets it decides.

  - `guest_policy: BetaClaudeTagGuestPolicy or null`

    What Claude does in a channel while a Slack guest is in it. The nearest settings level that sets it decides.

    - `BetaClaudeTagGuestPolicyAllow object`

      Claude answers in the channel.

      - `type: "allow"`

    - `BetaClaudeTagGuestPolicyRestrict object`

      Claude does not answer in the channel.

      - `type: "restrict"`

    - `BetaClaudeTagGuestPolicyChannelOnly object`

      Claude answers with only the Bundles attached to the channel itself.

      - `type: "channel_only"`

  - `instructions: string or null`

    Instructions for Claude. Instructions add up: the text from every settings level that sets them is joined, broadest first.

  - `model: string or null`

    The model Claude uses: a model identifier or the name of a model line. The nearest settings level that sets it decides. When none does, Claude uses the product's default model.

  - `reply_mode: BetaClaudeTagReplyMode or null`

    How Claude takes part in the channel. Only a channel stores one, and it is never inherited from another settings level, so it is always null on a workspace. Null on a channel means the channel does not store one yet: Claude then follows the reply mode chosen in Slack, or `automatic` if none was chosen. A stored reply mode can be changed but never cleared.

    - `BetaClaudeTagReplyModeAutomatic object`

      Claude reads along and joins in when it can help, and pauses on its own in quiet or busy channels.

      - `type: "automatic"`

    - `BetaClaudeTagReplyModeMentionOnly object`

      Claude replies only when it is @-mentioned.

      - `type: "mention_only"`

    - `BetaClaudeTagReplyModeAlwaysAwake object`

      Like `automatic`, but Claude never pauses on its own. Available where it is enabled for the channel.

      - `type: "always_awake"`

    - `BetaClaudeTagReplyModeThread object`

      Every new top-level message in the channel gets its own reply from Claude, in a thread under it. Available where it is enabled for the channel, and only once Claude has been used in the channel.

      - `type: "thread"`
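
The inheritance rules above can be modeled locally. This is a sketch, not the service's implementation: `resolve_settings` and the `builtin_defaults` argument are hypothetical, and parent and Grid channels are left out.

```python
# Settings decided by the nearest level that sets them.
NEAREST_WINS = ("enabled", "environment_id", "guest_policy", "model")


def resolve_settings(
    levels: list[dict], builtin_defaults: dict, separator: str = "\n\n"
) -> dict:
    """Hypothetical model. `levels` is ordered broadest first, nearest last."""
    resolved = {}
    for name in NEAREST_WINS:
        # Compare with None so that a stored False still counts as set.
        values = [lv[name] for lv in levels if lv.get(name) is not None]
        resolved[name] = values[-1] if values else builtin_defaults.get(name)

    # Instructions add up, with a blank line between them.
    texts = [lv["instructions"] for lv in levels if lv.get("instructions")]
    resolved["instructions"] = separator.join(texts) if texts else None

    # reply_mode is read from the addressed level only, never inherited.
    resolved["reply_mode"] = levels[-1].get("reply_mode")
    return resolved
```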

### Beta Claude Tag Settings Create

- `BetaClaudeTagSettingsCreate object`

  The settings in a request that sets up a Slack channel. A setting left out is not set. A setting sent as null is cleared, except `reply_mode`, which null never clears.

  - `enabled: optional boolean or null`

    Whether Claude is on. `true` on a channel turns Claude on in it even when its workspace stores `false`. Null clears it.

  - `environment_id: optional string or null`

    The environment Claude's sessions run in: the identifier of an active environment of the organization, starting with `env_`, or of a self-hosted runner pool of the organization that every member may use, starting with `ccpool_`. Null clears it.

    minLength: 1, maxLength: 64

  - `guest_policy: optional BetaClaudeTagGuestPolicy or null`

    What Claude does in a channel while a Slack guest is in it. Null clears it.

    - `BetaClaudeTagGuestPolicyAllow object`

      Claude answers in the channel.

      - `type: "allow"`

    - `BetaClaudeTagGuestPolicyRestrict object`

      Claude does not answer in the channel.

      - `type: "restrict"`

    - `BetaClaudeTagGuestPolicyChannelOnly object`

      Claude answers with only the Bundles attached to the channel itself.

      - `type: "channel_only"`

  - `instructions: optional string or null`

    Instructions for Claude, up to 8,192 characters after leading and trailing white space is trimmed. Null or blank text clears them.

  - `model: optional string or null`

    The model Claude uses: the identifier of a model, or the name of a model line, that the organization is entitled to for Claude Tag. Null clears it.

    minLength: 1, maxLength: 128

  - `reply_mode: optional BetaClaudeTagReplyMode or null`

    How Claude takes part in the channel: `automatic`, `mention_only`, `always_awake` or `thread`. Only a channel takes one: a workspace update that sends a value is refused, and one that sends null changes nothing. Null never clears it, because a stored reply mode can be changed but never cleared: null changes nothing on a channel that stores none and is refused on a channel that stores one. To get Claude's default behavior, send `automatic`.

    - `BetaClaudeTagReplyModeAutomatic object`

      Claude reads along and joins in when it can help, and pauses on its own in quiet or busy channels.

      - `type: "automatic"`

    - `BetaClaudeTagReplyModeMentionOnly object`

      Claude replies only when it is @-mentioned.

      - `type: "mention_only"`

    - `BetaClaudeTagReplyModeAlwaysAwake object`

      Like `automatic`, but Claude never pauses on its own. Available where it is enabled for the channel.

      - `type: "always_awake"`

    - `BetaClaudeTagReplyModeThread object`

      Every new top-level message in the channel gets its own reply from Claude, in a thread under it. Available where it is enabled for the channel, and only once Claude has been used in the channel.

      - `type: "thread"`
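
The length and prefix rules above can be checked before a request is sent. A minimal sketch with a hypothetical `check_settings` helper; it cannot verify server-side conditions such as model entitlement or whether an environment is active.

```python
def check_settings(settings: dict) -> list[str]:
    """Hypothetical pre-flight check. Returns the names of invalid fields."""
    invalid = []

    env = settings.get("environment_id")
    if env is not None and not (
        1 <= len(env) <= 64 and env.startswith(("env_", "ccpool_"))
    ):
        invalid.append("environment_id")

    # The limit applies after trimming.
    text = settings.get("instructions")
    if text is not None and len(text.strip()) > 8192:
        invalid.append("instructions")

    model = settings.get("model")
    if model is not None and not 1 <= len(model) <= 128:
        invalid.append("model")

    return invalid
```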

### Beta Claude Tag Settings Update

- `BetaClaudeTagSettingsUpdate object`

  The settings to change. A setting left out is unchanged. A setting sent as null is cleared, so it is inherited, except `reply_mode`, which null never clears.

  - `enabled: optional boolean or null`

    Whether Claude is on. `true` on a channel turns Claude on in it even when its workspace stores `false`. Null clears it.

  - `environment_id: optional string or null`

    The environment Claude's sessions run in: the identifier of an active environment of the organization, starting with `env_`, or of a self-hosted runner pool of the organization that every member may use, starting with `ccpool_`. Null clears it.

    minLength: 1, maxLength: 64

  - `guest_policy: optional BetaClaudeTagGuestPolicy or null`

    What Claude does in a channel while a Slack guest is in it. Null clears it.

    - `BetaClaudeTagGuestPolicyAllow object`

      Claude answers in the channel.

      - `type: "allow"`

    - `BetaClaudeTagGuestPolicyRestrict object`

      Claude does not answer in the channel.

      - `type: "restrict"`

    - `BetaClaudeTagGuestPolicyChannelOnly object`

      Claude answers with only the Bundles attached to the channel itself.

      - `type: "channel_only"`

  - `instructions: optional string or null`

    Instructions for Claude, up to 8,192 characters after leading and trailing white space is trimmed. Null or blank text clears them.

  - `model: optional string or null`

    The model Claude uses: the identifier of a model, or the name of a model line, that the organization is entitled to for Claude Tag. Null clears it.

    minLength: 1, maxLength: 128

  - `reply_mode: optional BetaClaudeTagReplyMode or null`

    How Claude takes part in the channel: `automatic`, `mention_only`, `always_awake` or `thread`. Only a channel takes one: a workspace update that sends a value is refused, and one that sends null changes nothing. Null never clears it, because a stored reply mode can be changed but never cleared: null changes nothing on a channel that stores none and is refused on a channel that stores one. To get Claude's default behavior, send `automatic`.

    - `BetaClaudeTagReplyModeAutomatic object`

      Claude reads along and joins in when it can help, and pauses on its own in quiet or busy channels.

      - `type: "automatic"`

    - `BetaClaudeTagReplyModeMentionOnly object`

      Claude replies only when it is @-mentioned.

      - `type: "mention_only"`

    - `BetaClaudeTagReplyModeAlwaysAwake object`

      Like `automatic`, but Claude never pauses on its own. Available where it is enabled for the channel.

      - `type: "always_awake"`

    - `BetaClaudeTagReplyModeThread object`

      Every new top-level message in the channel gets its own reply from Claude, in a thread under it. Available where it is enabled for the channel, and only once Claude has been used in the channel.

      - `type: "thread"`
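
The difference between leaving a setting out and sending null, along with the `reply_mode` exceptions, can be modeled as follows. This is a local sketch of the rules above, not the service's code; `apply_update` and `UpdateRefused` are hypothetical names.

```python
class UpdateRefused(Exception):
    """Hypothetical stand-in for a refused request."""


def apply_update(stored: dict, update: dict, is_channel: bool) -> dict:
    """Return the settings a level would store after the update."""
    result = dict(stored)  # settings left out of `update` stay unchanged
    for name, value in update.items():
        if name == "reply_mode":
            if value is None:
                if stored.get("reply_mode") is not None:
                    raise UpdateRefused("a stored reply mode cannot be cleared")
                continue  # nothing stored, so null changes nothing
            if not is_channel:
                raise UpdateRefused("only a channel takes a reply mode")
        elif name == "instructions" and value is not None and not value.strip():
            value = None  # blank text clears the instructions
        result[name] = value  # None clears the setting, so it is inherited
    return result
```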

### Beta Claude Tag Slack Channel Identifiers

- `BetaClaudeTagSlackChannelIdentifiers object`

  The identifiers Slack shows for a channel. They are Slack's own, not identifiers of this API.

  - `channel_id: string`

    Slack's identifier for the channel, starting with `C` or `G`, such as `C0456EFGH`.

    minLength: 2, maxLength: 32

  - `workspace_id: string`

    Slack's identifier for the workspace the channel is in, starting with `T`, such as `T0123ABCD`.

    minLength: 2, maxLength: 32
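
Slack's identifiers are easy to confuse with this API's `slch_` and `slws_` identifiers, so a shape check can catch a mix-up early. A minimal sketch with a hypothetical `looks_like_slack_ids` helper; it checks only the prefix and length rules listed above.

```python
def looks_like_slack_ids(ids: dict) -> bool:
    """Hypothetical check of prefix and length only, not of existence."""
    channel_id = ids.get("channel_id", "")
    workspace_id = ids.get("workspace_id", "")
    channel_ok = 2 <= len(channel_id) <= 32 and channel_id.startswith(("C", "G"))
    workspace_ok = 2 <= len(workspace_id) <= 32 and workspace_id.startswith("T")
    return channel_ok and workspace_ok
```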

### Beta Claude Tag Slack Channel Setting Source

- `BetaClaudeTagSlackChannelSettingSource object`

  The value comes from the addressed Slack channel itself.

  - `type: "slack_channel"`

  - `slack_channel_id: string`

    The channel's identifier, starting with `slch_`.

### Beta Claude Tag Slack Default Setting Source

- `BetaClaudeTagSlackDefaultSettingSource object`

  The value comes from the organization's Slack defaults, which have no identifier.

  - `type: "slack_default"`

### Beta Claude Tag Slack Grid Channel Setting Source

- `BetaClaudeTagSlackGridChannelSettingSource object`

  The value comes from the addressed channel as it is set up under another workspace of its Enterprise Grid: a channel shared across the Grid keeps one Slack channel identifier in every workspace that sees it.

  - `type: "slack_grid_channel"`

  - `slack: BetaClaudeTagSlackChannelIdentifiers`

    Slack's own identifiers for the channel under that other workspace.

    - `channel_id: string`

      Slack's identifier for the channel, starting with `C` or `G`, such as `C0456EFGH`.

      minLength: 2, maxLength: 32

    - `workspace_id: string`

      Slack's identifier for the workspace the channel is in, starting with `T`, such as `T0123ABCD`.

      minLength: 2, maxLength: 32

### Beta Claude Tag Slack Parent Channel Setting Source

- `BetaClaudeTagSlackParentChannelSettingSource object`

  The value comes from the channel that a code channel was started from. A parent channel contributes `instructions` and `environment_id` only.

  - `type: "slack_parent_channel"`

  - `slack_channel_id: string`

    The parent channel's identifier, starting with `slch_`.

### Beta Claude Tag Slack Workspace Identifiers

- `BetaClaudeTagSlackWorkspaceIdentifiers object`

  The identifier Slack shows for a workspace. It is Slack's own, not an identifier of this API.

  - `workspace_id: string`

    Slack's identifier for the workspace, starting with `T`, such as `T0123ABCD`.

### Beta Claude Tag Slack Workspace Setting Source

- `BetaClaudeTagSlackWorkspaceSettingSource object`

  The value comes from a Slack workspace of the organization.

  - `type: "slack_workspace"`

  - `slack_workspace_id: string`

    The workspace's identifier, starting with `slws_`.

### Beta Claude Tag Writes Not Enabled Error Details

- `BetaClaudeTagWritesNotEnabledErrorDetails object`

  - `error_code: "claude_tag_writes_not_enabled"`

### Beta Compliance Configuration Restricted Error Details

- `BetaComplianceConfigurationRestrictedErrorDetails object`

  - `error_code: "compliance_configuration_restricted"`

### Beta Domain Already Exists Error Details

- `BetaDomainAlreadyExistsErrorDetails object`

  - `domain_id: string`

    The identifier of the existing Bundle Domain that has the same `match` and `action`, starting with `apr_`.

  - `error_code: "domain_already_exists"`

### Beta Domain Limit Exceeded Error Details

- `BetaDomainLimitExceededErrorDetails object`

  - `error_code: "domain_limit_exceeded"`

### Beta Domain Read Only Error Details

- `BetaDomainReadOnlyErrorDetails object`

  - `error_code: "domain_read_only"`

### Beta Organization Level Scoped API Key Required Error Details

- `BetaOrganizationLevelScopedAPIKeyRequiredErrorDetails object`

  - `error_code: "organization_level_scoped_api_key_required"`

### Beta Plugin Limit Exceeded Error Details

- `BetaPluginLimitExceededErrorDetails object`

  - `error_code: "plugin_limit_exceeded"`

### Beta Plugin Not Available Error Details

- `BetaPluginNotAvailableErrorDetails object`

  - `error_code: "plugin_not_available"`

  - `plugin_ids: array of string`

    Each identifier in the request that names no Plugin available to the organization, in the order sent.

### Beta Repository Limit Exceeded Error Details

- `BetaRepositoryLimitExceededErrorDetails object`

  - `error_code: "repository_limit_exceeded"`

### Beta Repository Not Available Error Details

- `BetaRepositoryNotAvailableErrorDetails object`

  - `error_code: "repository_not_available"`

  - `repositories: array of string`

    Each added entry that names nothing available to the organization, as sent and in the order sent.

### Beta Repository Read Only Error Details

- `BetaRepositoryReadOnlyErrorDetails object`

  - `error_code: "repository_read_only"`

  - `repositories: array of string`

    Each added entry of `repositories` that would raise read-only access the Bundle grants, as sent and in the order sent.

### Beta Repository Renamed Error Details

- `BetaRepositoryRenamedErrorDetails object`

  - `current_names: map[string]`

    Each added entry that is a former name of a repository, as sent, mapped to the repository's current entry.

  - `error_code: "repository_renamed"`

### Beta Repository Writable Error Details

- `BetaRepositoryWritableErrorDetails object`

  - `error_code: "repository_writable"`

  - `repositories: array of string`

    Each added entry of `read_only_repositories` that names a repository the Bundle grants write access to, as sent and in the order sent.

### Beta Slack Channel Set Up Environment Not Found Error Details

- `BetaSlackChannelSetUpEnvironmentNotFoundErrorDetails object`

  - `error_code: "slack_channel_set_up_environment_not_found"`

  - `slack_channel_id: string`

    The identifier of the channel the request set up, starting with `slch_`.

### Beta Slack Channel Set Up Settings Conflict Error Details

- `BetaSlackChannelSetUpSettingsConflictErrorDetails object`

  - `error_code: "slack_channel_set_up_settings_conflict"`

    A stable code that names the cause.

  - `slack_channel_id: string`

    The identifier of the channel the request set up, starting with `slch_`.

### Beta Slack Channel Set Up Settings Refused Error Details

- `BetaSlackChannelSetUpSettingsRefusedErrorDetails object`

  - `error_code: "slack_channel_set_up_settings_refused"`

    A stable code that names the cause.

  - `slack_channel_id: string`

    The identifier of the channel the request set up, starting with `slch_`.

## Errors

### bundle_attachment_not_supported

HTTP status 400

- `error_code: "bundle_attachment_not_supported"`

  The Bundle has an attachment this API does not support editing, so the Bundle can be changed only in claude.ai.

  - `details: BetaBundleAttachmentNotSupportedErrorDetails`

    - `error_code: "bundle_attachment_not_supported"`

### bundle_limit_exceeded

HTTP status 400

- `error_code: "bundle_limit_exceeded"`

  The organization has reached the limit on Bundles.

  - `details: BetaBundleLimitExceededErrorDetails`

    - `error_code: "bundle_limit_exceeded"`

### bundle_on_call

HTTP status 400

- `error_code: "bundle_on_call"`

  This Bundle is managed in claude.ai and can't be changed through the API.

  - `details: BetaBundleOnCallErrorDetails`

    - `error_code: "bundle_on_call"`

### domain_limit_exceeded

HTTP status 400

- `error_code: "domain_limit_exceeded"`

  The Bundle holds as many Bundle Domains as it can. Only a create returns this.

  - `details: BetaDomainLimitExceededErrorDetails`

    - `error_code: "domain_limit_exceeded"`

### domain_read_only

HTTP status 400

- `error_code: "domain_read_only"`

  The Bundle Domain is read-only.

  - `details: BetaDomainReadOnlyErrorDetails`

    - `error_code: "domain_read_only"`

### plugin_limit_exceeded

HTTP status 400

- `error_code: "plugin_limit_exceeded"`

  The update adds an entry, and the list would hold more distinct entries than the limit.

  - `details: BetaPluginLimitExceededErrorDetails`

    - `error_code: "plugin_limit_exceeded"`

### plugin_not_available

HTTP status 400

- `error_code: "plugin_not_available"`

  The update adds a Plugin that is not available to the organization.

  - `details: BetaPluginNotAvailableErrorDetails`

    - `error_code: "plugin_not_available"`

    - `plugin_ids: array of string`

      Each identifier in the request that names no Plugin available to the organization, in the order sent.
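
A caller that can do without the unavailable Plugins might drop them and retry. A minimal sketch, assuming `details` is the parsed object shown above; `without_unavailable_plugins` is a hypothetical helper.

```python
def without_unavailable_plugins(sent_ids: list[str], details: dict) -> list[str]:
    """Hypothetical helper: keep the identifiers the error did not list."""
    unavailable = set(details["plugin_ids"])
    # A list comprehension preserves the order of the original request.
    return [plugin_id for plugin_id in sent_ids if plugin_id not in unavailable]
```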

### repository_limit_exceeded

HTTP status 400

- `error_code: "repository_limit_exceeded"`

  The update adds an entry, and the request or the Bundle would hold more than the limit.

  - `details: BetaRepositoryLimitExceededErrorDetails`

    - `error_code: "repository_limit_exceeded"`

### repository_not_available

HTTP status 400

- `error_code: "repository_not_available"`

  An added repository entry names nothing available to the organization.

  - `details: BetaRepositoryNotAvailableErrorDetails`

    - `error_code: "repository_not_available"`

    - `repositories: array of string`

      Each such entry as sent, in the order sent.

### repository_read_only

HTTP status 400

- `error_code: "repository_read_only"`

  An added entry of `repositories` would raise read-only access that the Bundle grants to write access, and the request leaves `read_only_repositories` out.

  - `details: BetaRepositoryReadOnlyErrorDetails`

    - `error_code: "repository_read_only"`

    - `repositories: array of string`

      Each such entry as sent, in the order sent.

### repository_renamed

HTTP status 400

- `error_code: "repository_renamed"`

  An added entry is a former name of a repository that is available to the organization.

  - `details: BetaRepositoryRenamedErrorDetails`

    - `current_names: map[string]`

      Each such entry as sent, mapped to the repository's current entry.

    - `error_code: "repository_renamed"`
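
Since `current_names` maps each entry as sent to its current form, a caller can rewrite its list and retry. A minimal sketch, assuming `details` is the parsed object shown above; `use_current_names` is a hypothetical helper.

```python
def use_current_names(sent_entries: list[str], details: dict) -> list[str]:
    """Hypothetical helper: swap former repository names for current ones."""
    current_names = details["current_names"]
    # Entries that are not in the map are kept as they were sent.
    return [current_names.get(entry, entry) for entry in sent_entries]
```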

### repository_writable

HTTP status 400

- `error_code: "repository_writable"`

  An added entry of `read_only_repositories` names a repository that the Bundle grants write access to, and the request leaves `repositories` out.

  - `details: BetaRepositoryWritableErrorDetails`

    - `error_code: "repository_writable"`

    - `repositories: array of string`

      Each such entry as sent, in the order sent.
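
`repository_read_only` and `repository_writable` are mirror images: each one refuses a change of access level when the request leaves the other list out. A local sketch of that reading, in which `access_conflict` is hypothetical, letter case is ignored and an `owner/*` entry covers the repositories of that GitHub organization:

```python
from typing import Optional


def overlaps(a: str, b: str) -> bool:
    """True if the entries are the same or one is an `owner/*` covering the other."""
    a, b = a.lower(), b.lower()
    return a == b or any(
        x.endswith("/*") and y.startswith(x[:-1]) for x, y in ((a, b), (b, a))
    )


def access_conflict(bundle: dict, request: dict) -> Optional[dict]:
    """Hypothetical model: return error details, or None if neither applies."""
    checks = (
        # (list sent, list left out, error code)
        ("repositories", "read_only_repositories", "repository_read_only"),
        ("read_only_repositories", "repositories", "repository_writable"),
    )
    for sent, other, code in checks:
        if sent in request and other not in request:
            # An added entry is one the Bundle doesn't hold in the same list.
            # It conflicts when it covers a repository in the Bundle's other list.
            current = {entry.lower() for entry in bundle.get(sent, [])}
            added = [e for e in request[sent] or [] if e.lower() not in current]
            held = bundle.get(other, [])
            clashes = [e for e in added if any(overlaps(e, h) for h in held)]
            if clashes:
                return {"error_code": code, "repositories": clashes}
    return None
```

Under this reading, neither error applies to a request that sends both lists.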

### slack_channel_set_up_settings_refused

HTTP status 400

- `error_code: "slack_channel_set_up_settings_refused"`

  The request set the channel up, and `settings` was then refused. The channel stays set up with every setting unset.

  - `details: BetaSlackChannelSetUpSettingsRefusedErrorDetails`

    - `error_code: "slack_channel_set_up_settings_refused"`

      A stable code that names the cause.

    - `slack_channel_id: string`

      The identifier of the channel the request set up, starting with `slch_`.

### api_key_scope_missing

HTTP status 403

- `error_code: "api_key_scope_missing"`

  The API key lacks the scope the request needs: `read:claude_tag` for a read, `write:claude_tag` for a change.

  - `details: BetaAPIKeyScopeMissingErrorDetails`

    - `error_code: "api_key_scope_missing"`
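
To report which scope is missing, a client can map the request to a read or a change. `required_scope` is a hypothetical helper.

```python
def required_scope(is_change: bool) -> str:
    """Hypothetical helper: the scope a request is expected to need."""
    if not is_change:
        return "read:claude_tag"
    return "write:claude_tag"
```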

### claude_tag_credentials_not_enabled

HTTP status 403

- `error_code: "claude_tag_credentials_not_enabled"`

  Bundle Credentials are not enabled for the organization. An organization owner can delete the credential in claude.ai.

  - `details: BetaClaudeTagCredentialsNotEnabledErrorDetails`

    - `error_code: "claude_tag_credentials_not_enabled"`

### claude_tag_writes_not_enabled

HTTP status 403

- `error_code: "claude_tag_writes_not_enabled"`

  Changes through the Claude Tag API are not enabled for the organization.

  - `details: BetaClaudeTagWritesNotEnabledErrorDetails`

    - `error_code: "claude_tag_writes_not_enabled"`

### compliance_configuration_restricted

HTTP status 403

- `error_code: "compliance_configuration_restricted"`

  The organization's compliance configuration does not let Claude Tag store anything new.

  - `details: BetaComplianceConfigurationRestrictedErrorDetails`

    - `error_code: "compliance_configuration_restricted"`

### organization_level_scoped_api_key_required

HTTP status 403

- `error_code: "organization_level_scoped_api_key_required"`

  The credential is not a scoped API key that is bound at the organization level.

  - `details: BetaOrganizationLevelScopedAPIKeyRequiredErrorDetails`

    - `error_code: "organization_level_scoped_api_key_required"`

### slack_channel_set_up_environment_not_found

HTTP status 404

- `error_code: "slack_channel_set_up_environment_not_found"`

  `settings.environment_id` names no Environment within the organization's reach, and the request had already set the channel up. The channel stays set up with every setting unset.

  - `details: BetaSlackChannelSetUpEnvironmentNotFoundErrorDetails`

    - `error_code: "slack_channel_set_up_environment_not_found"`

    - `slack_channel_id: string`

      The identifier of the channel the request set up, starting with `slch_`.

### domain_already_exists

HTTP status 409

- `error_code: "domain_already_exists"`

  Another Bundle Domain of the Bundle has the same `match` and `action`.

  - `details: BetaDomainAlreadyExistsErrorDetails`

    - `domain_id: string`

      The identifier of the existing Bundle Domain, starting with `apr_`.

    - `error_code: "domain_already_exists"`

### slack_channel_set_up_settings_conflict

HTTP status 409

- `error_code: "slack_channel_set_up_settings_conflict"`

  The request set the channel up, and something else then changed or removed the channel. No part of `settings` was stored.

  - `details: BetaSlackChannelSetUpSettingsConflictErrorDetails`

    - `error_code: "slack_channel_set_up_settings_conflict"`

      A stable code that names the cause.

    - `slack_channel_id: string`

      The identifier of the channel the request set up, starting with `slch_`.
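Some of these errors carry a resource identifier in `details` next to `error_code`. The following is a minimal sketch of reading both from an error body. The helpers `json_string` and `describe_error` and the identifier `apr_example` are hypothetical, and the sample body is trimmed to the fields the script reads.

```bash
# Hypothetical helper: print the first string value stored under KEY ($1) in
# the JSON on stdin. Assumes values contain no commas, braces, or escapes.
json_string() {
  tr ',{' '\n\n' |
    sed -n "s/^[[:space:]]*\"$1\"[[:space:]]*:[[:space:]]*\"\([^\"]*\)\".*/\1/p" |
    sed -n 1p
}

# Hypothetical helper: print the error code, followed by the related
# identifier when the code is one that carries an identifier.
describe_error() {
  body=$(cat)
  code=$(printf '%s\n' "$body" | json_string error_code)
  case "$code" in
    domain_already_exists) key=domain_id ;;
    slack_channel_set_up_*) key=slack_channel_id ;;
    *) key= ;;
  esac
  if [ -n "$key" ]; then
    printf '%s %s\n' "$code" "$(printf '%s\n' "$body" | json_string "$key")"
  else
    printf '%s\n' "${code:-unknown}"
  fi
}

# "apr_example" is a made-up identifier.
echo '{"error":{"details":{"error_code":"domain_already_exists","domain_id":"apr_example"}}}' |
  describe_error
# prints: domain_already_exists apr_example
```

The `sed` match keeps the sketch free of dependencies; a JSON parser such as `jq` is the safer choice for production scripts.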

## Claude Tag › Slack Channels

### Set Up Slack Channel

**POST** `/v1/organizations/claude_tag/slack_channels`

Set up a Slack channel for Claude Tag and return it with its identifier. If the channel is already set up (in claude.ai, by Claude's first use in it, or by an earlier request), the existing channel is returned, so the request can be repeated. When `settings` is sent, it is applied as Update Slack Channel applies it.

Before a channel is set up, Claude's Slack app confirms with Slack that the channel is in the workspace, is not archived, and is visible to the app. A channel that fails this check returns 404.

Setting up the channel and applying `settings` are two steps. If the second step is refused, the response is that refusal, the channel stays set up with every setting unset, and the error's `details.slack_channel_id` holds the channel's identifier.
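Because set-up and settings are separate steps, a caller can learn the channel's identifier even from a refused request. The sketch below shows one way to handle both outcomes; `json_string` and `set_up_channel` are hypothetical helper names, not part of the API.

```bash
# Hypothetical helper: print the first string value stored under KEY ($1) in
# the JSON on stdin. Assumes values contain no commas, braces, or escapes.
json_string() {
  tr ',{' '\n\n' |
    sed -n "s/^[[:space:]]*\"$1\"[[:space:]]*:[[:space:]]*\"\([^\"]*\)\".*/\1/p" |
    sed -n 1p
}

# Hypothetical helper. Usage: set_up_channel WORKSPACE_ID CHANNEL_ID SETTINGS_JSON
# Prints the channel identifier when the response holds one.
# Returns 0 on HTTP 200 and 1 on any other status.
set_up_channel() {
  # -w appends the HTTP status code on its own line after the body.
  response=$(curl -sS -w '\n%{http_code}' \
    https://api.anthropic.com/v1/organizations/claude_tag/slack_channels \
    -H 'Content-Type: application/json' \
    -H 'anthropic-version: 2026-10-21' \
    -H 'anthropic-beta: experimental-claude-tag-2026-10-21' \
    -H "Authorization: Bearer $ANTHROPIC_API_KEY" \
    -d "{\"slack\": {\"workspace_id\": \"$1\", \"channel_id\": \"$2\"}, \"settings\": $3}") || return 1
  http_status=$(printf '%s\n' "$response" | tail -n 1)
  body=$(printf '%s\n' "$response" | sed '$d')
  if [ "$http_status" = 200 ]; then
    printf '%s\n' "$body" | json_string id
    return 0
  fi
  # Prints nothing when the error has no details.slack_channel_id.
  printf '%s\n' "$body" | json_string slack_channel_id
  return 1
}
```

For example, `set_up_channel T0123ABCD C0456EFGH '{"enabled": true}'`. A failure that still prints an identifier means the request set the channel up but did not store the settings.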

#### Headers

- `"anthropic-version": optional string`

  The version of the Claude API you want to use.

  Read more about versioning and our version history [here](https://platform.claude.com/docs/en/api/versioning?sdk=http).

- `"anthropic-beta": optional array of AnthropicBeta`

  This endpoint is in beta: requests must send `experimental-claude-tag-2026-10-21` in this header.

  - `string`

  - `"computer-use-2024-10-22"`

  - `"computer-use-2025-01-24"`

  - `"output-128k-2025-02-19"`

  - `"mcp-client-2025-04-04"`

  - `"mcp-client-2025-11-20"`

  - `"dev-full-thinking-2025-05-14"`

  - `"interleaved-thinking-2025-05-14"`

  - `"code-execution-2025-05-22"`

  - `"context-1m-2025-08-07"`

  - `"context-management-2025-06-27"`

  - `"model-context-window-exceeded-2025-08-26"`

  - `"fast-mode-2026-02-01"`

  - `"output-300k-2026-03-24"`

  - `"user-profiles-2026-03-24"`

  - `"user-profiles-2026-08-18"`

  - `"user-profiles-2026-09-04"`

  - `"advisor-tool-2026-03-01"`

  - `"managed-agents-2026-04-01"`

  - `"dreaming-2026-04-21"`

  - `"thinking-token-count-2026-05-13"`

  - `"server-side-fallback-2026-06-01"`

  - `"server-side-fallback-2026-07-01"`

  - `"fallback-credit-2026-06-01"`

  - `"fallback-credit-2026-07-01"`

  - `"agent-memory-2026-07-22"`

  - `"mid-conversation-tool-changes-2026-07-01"`

  - `"compact-2026-01-12"`

  - `"computer-use-2025-11-24"`

  - `"mcp-tunnels-2026-06-22"`

  - `"structured-outputs-2025-11-13"`

  - `"task-budgets-2026-03-13"`

  - `"thinking-display-updates-2026-08-18"`

  - `"mid-conversation-output-config-2026-07-01"`

  - `"thinking-binding-controls-2026-08-01"`

  - `"mid-conversation-system-clear-at-2026-08-21"`

  - `"compact-2026-09-04"`

  - `"inline-tools-2026-09-15"`

  - `"mcp-client-2026-09-15"`

  - `"ce-plugins-2026-09-01"`

  - `"spend-limit-reads-2026-09-26"`

  - `"telemetry-destinations-2026-08-11"`

  - `"webhooks-2026-10-07"`

  - `"admin-user-sign-out-2026-10-08"`

  - `"message-threads-2026-08-12"`

  - `"analytics-usage-cost-2026-08-24"`

  - `"experimental-claude-tag-2026-10-21"`

  - `"admin-ip-allowlist-2026-10-22"`

  - `"ce-claude-code-managed-settings-2026-10-06"`

  - `"ce-connectors-2026-09-16"`

  - `"ce-project-tags-2026-10-09"`

  - `"efs-2026-10-01"`

  - `"google-managed-data-controls-2026-09-01"`

  - `"mcp-client-2026-11-21"`

  - `"platform-efs-attestation-2026-11-05"`

  - `"resumption-2026-10-08"`

  - `"thinking-display-titles-2026-12-01"`

  - `"user-profiles-billing-2026-10-01"`

#### Body parameters

- `slack: BetaClaudeTagSlackChannelIdentifiers`

  Slack's own identifiers for the channel to set up. The organization must own the workspace.

  - `channel_id: string`

    Slack's identifier for the channel, starting with `C` or `G`, such as `C0456EFGH`.

    minLength: 2, maxLength: 32

  - `workspace_id: string`

    Slack's identifier for the workspace the channel is in, starting with `T`, such as `T0123ABCD`.

    minLength: 2, maxLength: 32

- `settings: optional BetaClaudeTagSettingsCreate`

  Settings to store on the channel, applied as Update Slack Channel applies them.

  - `enabled: optional boolean or null`

    Whether Claude is on. `true` on a channel turns Claude on in it even when its workspace stores `false`. Null clears it.

  - `environment_id: optional string or null`

    The environment Claude's sessions run in: the identifier of an active environment of the organization, starting with `env_`, or of a self-hosted runner pool of the organization that every member may use, starting with `ccpool_`. Null clears it.

    minLength: 1, maxLength: 64

  - `guest_policy: optional BetaClaudeTagGuestPolicy or null`

    What Claude does in a channel while a Slack guest is in it. Null clears it.

    - `BetaClaudeTagGuestPolicyAllow object`

      Claude answers in the channel.

      - `type: "allow"`

    - `BetaClaudeTagGuestPolicyRestrict object`

      Claude does not answer in the channel.

      - `type: "restrict"`

    - `BetaClaudeTagGuestPolicyChannelOnly object`

      Claude answers with only the Bundles attached to the channel itself.

      - `type: "channel_only"`

  - `instructions: optional string or null`

    Instructions for Claude, up to 8,192 characters after leading and trailing white space is trimmed. Null or blank text clears them.

  - `model: optional string or null`

    The model Claude uses: the identifier of a model, or the name of a model line, that the organization is entitled to for Claude Tag. Null clears it.

    minLength: 1, maxLength: 128

  - `reply_mode: optional BetaClaudeTagReplyMode or null`

    How Claude takes part in the channel: `automatic`, `mention_only`, `always_awake` or `thread`. Only a channel takes a reply mode: a workspace update that sends a value is refused, and one that sends null changes nothing. A stored reply mode can be changed but never cleared, so null changes nothing on a channel that stores none and is refused on a channel that stores one. To get Claude's default behavior, send `automatic`.

    - `BetaClaudeTagReplyModeAutomatic object`

      Claude reads along and joins in when it can help, and pauses on its own in quiet or busy channels.

      - `type: "automatic"`

    - `BetaClaudeTagReplyModeMentionOnly object`

      Claude replies only when it is @-mentioned.

      - `type: "mention_only"`

    - `BetaClaudeTagReplyModeAlwaysAwake object`

      Like `automatic`, but Claude never pauses on its own. Available where it is enabled for the channel.

      - `type: "always_awake"`

    - `BetaClaudeTagReplyModeThread object`

      Every new top-level message in the channel gets its own reply from Claude, in a thread under it. Available where it is enabled for the channel, and only once Claude has been used in the channel.

      - `type: "thread"`
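`guest_policy` and `reply_mode` are objects with a `type` member rather than plain strings, and `reply_mode` is the one setting that null does not clear. The sketch below builds a request body that respects both rules. The function `set_up_body`, its `default` keyword, and the chosen `guest_policy` and `model` values are illustrative assumptions.

```bash
# Hypothetical helper. Usage: set_up_body WORKSPACE_ID CHANNEL_ID REPLY_MODE
# REPLY_MODE is one of the four documented types, or "default" (a keyword
# invented for this sketch).
set_up_body() {
  case "$3" in
    # Null cannot clear a stored reply mode, so send "automatic" instead.
    default) mode=automatic ;;
    automatic | mention_only | always_awake | thread) mode=$3 ;;
    *) echo "unknown reply mode: $3" >&2; return 1 ;;
  esac
  # "model": null clears any model stored on the channel.
  cat <<EOF
{
  "slack": {"workspace_id": "$1", "channel_id": "$2"},
  "settings": {
    "guest_policy": {"type": "channel_only"},
    "model": null,
    "reply_mode": {"type": "$mode"}
  }
}
EOF
}

set_up_body T0123ABCD C0456EFGH default
```

The output can be piped to `curl` with `-d @-`, which reads the request body from standard input.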

#### Returns

- `BetaClaudeTagSlackChannel object`

  A Slack channel set up for Claude Tag, with the settings it stores or, with `include_inherited`, the settings that apply in it.

  - `type: "slack_channel"`

  - `id: string`

    The channel's identifier, starting with `slch_`. It stays the same while the channel is set up, with one exception: a channel that is not configured can get a new identifier. A channel that is removed and set up again also gets a new one. The old identifier then returns 404; look the channel up by its Slack identifiers to find the new one.

  - `created_at: string`

    Time the channel was set up, by whichever route. It stays the same as long as `id` does.

    format: date-time

  - `settings: BetaClaudeTagSettings`

    What the channel itself stores or, with `include_inherited`, what applies in it. `sources` says which.

    - `enabled: boolean or null`

      Whether Claude is on. The nearest settings level that sets it decides.

    - `environment_id: string or null`

      The environment Claude's sessions run in: the identifier of an environment, starting with `env_`, or of a self-hosted runner pool, starting with `ccpool_`. The nearest settings level that sets it decides.

    - `guest_policy: BetaClaudeTagGuestPolicy or null`

      What Claude does in a channel while a Slack guest is in it. The nearest settings level that sets it decides.

      - `BetaClaudeTagGuestPolicyAllow object`

        Claude answers in the channel.

        - `type: "allow"`

      - `BetaClaudeTagGuestPolicyRestrict object`

        Claude does not answer in the channel.

        - `type: "restrict"`

      - `BetaClaudeTagGuestPolicyChannelOnly object`

        Claude answers with only the Bundles attached to the channel itself.

        - `type: "channel_only"`

    - `instructions: string or null`

      Instructions for Claude. Instructions add up: the text from every settings level that sets them is joined, broadest level first.

    - `model: string or null`

      The model Claude uses: a model identifier or the name of a model line. The nearest settings level that sets it decides. When none does, Claude uses the product's default model.

    - `reply_mode: BetaClaudeTagReplyMode or null`

      How Claude takes part in the channel. Only a channel stores a reply mode, and no settings level passes one on, so it is always null on a workspace. Null on a channel means the channel stores none yet: Claude then follows the reply mode chosen in Slack if there is one, and `automatic` otherwise. A stored reply mode can be changed but never cleared.

      - `BetaClaudeTagReplyModeAutomatic object`

        Claude reads along and joins in when it can help, and pauses on its own in quiet or busy channels.

        - `type: "automatic"`

      - `BetaClaudeTagReplyModeMentionOnly object`

        Claude replies only when it is @-mentioned.

        - `type: "mention_only"`

      - `BetaClaudeTagReplyModeAlwaysAwake object`

        Like `automatic`, but Claude never pauses on its own. Available where it is enabled for the channel.

        - `type: "always_awake"`

      - `BetaClaudeTagReplyModeThread object`

        Every new top-level message in the channel gets its own reply from Claude, in a thread under it. Available where it is enabled for the channel, and only once Claude has been used in the channel.

        - `type: "thread"`

  - `slack: BetaClaudeTagSlackChannelIdentifiers`

    Slack's own identifiers for the channel.

    - `channel_id: string`

      Slack's identifier for the channel, starting with `C` or `G`, such as `C0456EFGH`.

      minLength: 2, maxLength: 32

    - `workspace_id: string`

      Slack's identifier for the workspace the channel is in, starting with `T`, such as `T0123ABCD`.

      minLength: 2, maxLength: 32

  - `sources: BetaClaudeTagSettingSources`

    For each setting, the settings level its value in `settings` comes from.

    - `enabled: BetaClaudeTagSettingSource or null`

      The settings level `enabled` comes from.

      - `BetaClaudeTagSlackChannelSettingSource object`

        The value comes from the addressed Slack channel itself.

        - `type: "slack_channel"`

        - `slack_channel_id: string`

          The channel's identifier, starting with `slch_`.

      - `BetaClaudeTagSlackWorkspaceSettingSource object`

        The value comes from a Slack workspace of the organization.

        - `type: "slack_workspace"`

        - `slack_workspace_id: string`

          The workspace's identifier, starting with `slws_`.

      - `BetaClaudeTagSlackParentChannelSettingSource object`

        The value comes from the channel that a code channel was started from. A parent channel contributes `instructions` and `environment_id` only.

        - `type: "slack_parent_channel"`

        - `slack_channel_id: string`

          The parent channel's identifier, starting with `slch_`.

      - `BetaClaudeTagSlackDefaultSettingSource object`

        The value comes from the organization's Slack defaults, which have no identifier.

        - `type: "slack_default"`

      - `BetaClaudeTagDefaultSettingSource object`

        No settings level sets a value, and the built-in default applies.

        - `type: "default"`

      - `BetaClaudeTagSlackGridChannelSettingSource object`

        The value comes from the addressed channel as it is set up under another workspace of its Enterprise Grid: a channel shared across the Grid keeps one Slack channel identifier in every workspace that sees it.

        - `type: "slack_grid_channel"`

        - `slack: BetaClaudeTagSlackChannelIdentifiers`

          Slack's own identifiers for the channel under that other workspace.

    - `environment_id: BetaClaudeTagSettingSource or null`

      The settings level `environment_id` comes from.

    - `guest_policy: BetaClaudeTagSettingSource or null`

      The settings level `guest_policy` comes from.

    - `instructions: array of BetaClaudeTagSettingSource`

      Every settings level that contributes text to `instructions`, broadest first, in the order their text is joined. Empty when none does.

      - `BetaClaudeTagSlackChannelSettingSource object`

        The value comes from the addressed Slack channel itself.

      - `BetaClaudeTagSlackWorkspaceSettingSource object`

        The value comes from a Slack workspace of the organization.

      - `BetaClaudeTagSlackParentChannelSettingSource object`

        The value comes from the channel that a code channel was started from. A parent channel contributes `instructions` and `environment_id` only.

      - `BetaClaudeTagSlackDefaultSettingSource object`

        The value comes from the organization's Slack defaults, which have no identifier.

      - `BetaClaudeTagDefaultSettingSource object`

        No settings level sets a value, and the built-in default applies.

      - `BetaClaudeTagSlackGridChannelSettingSource object`

        The value comes from the addressed channel as it is set up under another workspace of its Enterprise Grid: a channel shared across the Grid keeps one Slack channel identifier in every workspace that sees it.

    - `model: BetaClaudeTagSettingSource or null`

      The settings level `model` comes from.

    - `reply_mode: BetaClaudeTagSettingSource or null`

      The settings level `reply_mode` comes from: the channel, when it stores one. With `include_inherited=true` and no stored mode, it is `default`.

  - `updated_at: string`

    Time Claude Tag's record of the channel last changed. It moves on every change to a setting, and it can also move when data that no response includes changes. A later value therefore means the channel should be read again, not that a setting changed. Attaching or detaching a Bundle does not by itself move it.

    format: date-time
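The settings above follow three rules: most take the value of the nearest level that sets them, `instructions` add up, and `reply_mode` is never inherited. The following models those rules locally as a sketch, not the service's implementation. It uses the order channel, workspace, Slack defaults (parent and Grid channels are left out) and a blank line between joined instructions; all function names are hypothetical.

```bash
# Print the first argument that is not "null". Arguments run nearest level
# first. Prints "null" when no level sets a value (built-in default applies).
nearest_value() {
  for value in "$@"; do
    if [ "$value" != null ]; then
      printf '%s\n' "$value"
      return 0
    fi
  done
  echo null
}

# Print every argument that is not "null". Arguments run broadest level first.
# Texts are separated by a blank line.
joined_instructions() {
  local sep=''
  for text in "$@"; do
    if [ "$text" != null ]; then
      printf '%s%s\n' "$sep" "$text"
      sep=$'\n'
    fi
  done
}

# Usage: effective_reply_mode STORED_ON_CHANNEL CHOSEN_IN_SLACK
effective_reply_mode() {
  nearest_value "$1" "$2" automatic
}

# Order: channel, workspace, Slack defaults.
nearest_value null false true   # prints: false
effective_reply_mode null null  # prints: automatic
joined_instructions 'Be polite.' null 'Keep replies short.'
```

In practice, `include_inherited=true` returns the resolved values, so a client does not need to compute them itself; `reply_mode` stays null unless the channel itself stores one.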

#### Errors

Any method can also return the general [HTTP errors](https://platform.claude.com/docs/en/api/errors?sdk=http).

Each code below is the value of `error.details.error_code` in the response body.

- `slack_channel_set_up_settings_refused` (HTTP status 400)

  The request set the channel up, and `settings` was then refused. The channel stays set up with every setting unset.

- `api_key_scope_missing` (HTTP status 403)

  The API key lacks the scope the request needs: `read:claude_tag` for a read, `write:claude_tag` for a change.

- `claude_tag_writes_not_enabled` (HTTP status 403)

  Changes through the Claude Tag API are not enabled for the organization.

- `compliance_configuration_restricted` (HTTP status 403)

  The organization's compliance configuration does not let Claude Tag store anything new.

- `organization_level_scoped_api_key_required` (HTTP status 403)

  The credential is not a scoped API key bound at the organization level.

- `environment_not_found` (HTTP status 404)

  `settings.environment_id` names no Environment within the organization's reach.

- `slack_channel_set_up_environment_not_found` (HTTP status 404)

  `settings.environment_id` names no Environment within the organization's reach, and the request had already set the channel up. The channel stays set up with every setting unset.

- `slack_channel_set_up_settings_conflict` (HTTP status 409)

  The request set the channel up, and something else then changed or removed the channel. No part of `settings` was stored.
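These codes call for different follow-ups: some point at the request, some at the API key, and some at the organization. One possible grouping is sketched below; the function `set_up_next_step` and the action labels it prints are assumptions made for illustration.

```bash
# Hypothetical helper: map error.details.error_code ($1) to a suggested action.
# The labels are invented for this sketch.
set_up_next_step() {
  case "$1" in
    # The channel is set up with every setting unset.
    slack_channel_set_up_settings_refused | slack_channel_set_up_environment_not_found)
      echo fix-settings-and-resend ;;
    # The channel was changed or removed after set-up.
    slack_channel_set_up_settings_conflict)
      echo read-channel-again ;;
    environment_not_found)
      echo fix-environment-id ;;
    api_key_scope_missing | organization_level_scoped_api_key_required)
      echo change-api-key ;;
    claude_tag_writes_not_enabled | compliance_configuration_restricted)
      echo check-organization-configuration ;;
    # Any other code, including the general HTTP errors.
    *)
      echo inspect-response ;;
  esac
}

set_up_next_step api_key_scope_missing  # prints: change-api-key
```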

#### Example

```bash
curl https://api.anthropic.com/v1/organizations/claude_tag/slack_channels \
    -H 'Content-Type: application/json' \
    -H 'anthropic-version: 2026-10-21' \
    -H 'anthropic-beta: experimental-claude-tag-2026-10-21' \
    -H "Authorization: Bearer $ANTHROPIC_API_KEY" \
    -d '{
          "slack": {
            "channel_id": "C0456EFGH",
            "workspace_id": "T0123ABCD"
          },
          "settings": {
            "enabled": true,
            "instructions": "Keep replies short."
          }
        }'
```

##### Response (200)

```json
{
  "id": "id",
  "created_at": "2019-12-27T18:11:19.117Z",
  "settings": {
    "enabled": true,
    "environment_id": "environment_id",
    "guest_policy": {
      "type": "allow"
    },
    "instructions": "instructions",
    "model": "model",
    "reply_mode": {
      "type": "automatic"
    }
  },
  "slack": {
    "channel_id": "C0456EFGH",
    "workspace_id": "T0123ABCD"
  },
  "sources": {
    "enabled": {
      "slack_channel_id": "slack_channel_id",
      "type": "slack_channel"
    },
    "environment_id": {
      "slack_channel_id": "slack_channel_id",
      "type": "slack_channel"
    },
    "guest_policy": {
      "slack_channel_id": "slack_channel_id",
      "type": "slack_channel"
    },
    "instructions": [
      {
        "slack_channel_id": "slack_channel_id",
        "type": "slack_channel"
      }
    ],
    "model": {
      "slack_channel_id": "slack_channel_id",
      "type": "slack_channel"
    },
    "reply_mode": {
      "slack_channel_id": "slack_channel_id",
      "type": "slack_channel"
    }
  },
  "type": "slack_channel",
  "updated_at": "2019-12-27T18:11:19.117Z"
}
```

### List Slack Channels

**GET** `/v1/organizations/claude_tag/slack_channels`

List the Slack channels that are set up in one Slack workspace, newest first by `created_at`. A channel that is not set up is not listed; Slack holds the full list of a workspace's channels. A workspace that the organization owns only through a Slack Enterprise Grid returns 404 until it is set up.

To look up one channel by its Slack identifiers, also pass `slack_channel_id`. `data` then holds that channel, or is empty when the channel is not set up, and `limit` and `page` are ignored.

With `include_inherited=true`, each channel's `settings` holds what applies in it, and the request fails with 503 rather than resolve against a settings level that could not be read. A `page` cursor resumes only a request with the same `include_inherited` value.
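The single-channel lookup is how a caller finds a channel's current `slch_` identifier, for example after an old one starts returning 404. A minimal sketch, in which `json_string` and `find_channel_id` are hypothetical helper names:

```bash
# Hypothetical helper: print the first string value stored under KEY ($1) in
# the JSON on stdin. Assumes values contain no commas, braces, or escapes.
json_string() {
  tr ',{' '\n\n' |
    sed -n "s/^[[:space:]]*\"$1\"[[:space:]]*:[[:space:]]*\"\([^\"]*\)\".*/\1/p" |
    sed -n 1p
}

# Hypothetical helper. Usage: find_channel_id SLACK_WORKSPACE_ID SLACK_CHANNEL_ID
# Prints the channel's id, or nothing when the channel is not set up.
# Returns 1 when the request fails (-f makes curl fail on HTTP errors).
find_channel_id() {
  body=$(curl -fsS -G \
    https://api.anthropic.com/v1/organizations/claude_tag/slack_channels \
    -H 'anthropic-version: 2026-10-21' \
    -H 'anthropic-beta: experimental-claude-tag-2026-10-21' \
    -H "Authorization: Bearer $ANTHROPIC_API_KEY" \
    -d "slack_workspace_id=$1" \
    -d "slack_channel_id=$2") || return 1
  printf '%s\n' "$body" | json_string id
}
```

For example, `find_channel_id T0123ABCD C0456EFGH`. Both arguments are Slack's identifiers, not Claude Tag's.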

#### Query parameters

- `slack_workspace_id: string`

  The Slack workspace whose channels to list: Slack's identifier for it, as in the channel object's `slack.workspace_id`, not the workspace object's `id`.

- `include_inherited: optional boolean`

  When `true`, `settings` holds what applies in each channel once the settings levels above it are taken into account, and every member of `sources` names the level a value comes from. When `false` or left out, `settings` holds what each channel itself stores.

- `limit: optional number`

  Number of items to return per page, between 1 and 100. Defaults to 20.

  format: int32, maximum: 100

- `page: optional string`

  Opaque cursor from a previous response's `next_page`.

- `slack_channel_id: optional string`

  Slack's identifier for one channel of that workspace, as in the channel object's `slack.channel_id`, not the channel object's `id`. When it is set, `data` holds only that channel, or is empty when the channel is not set up.
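`limit` and `page` together page through a workspace. The sketch below follows `next_page` until it is null and sends the same `include_inherited` value on every request, since a cursor resumes only a matching request. The names `json_strings` and `list_channel_ids` are hypothetical.

```bash
# Hypothetical helper: print every string value stored under KEY ($1) in the
# JSON on stdin. Null values are skipped. Assumes values, including the
# cursor, contain no commas, braces, or escapes.
json_strings() {
  tr ',{' '\n\n' |
    sed -n "s/^[[:space:]]*\"$1\"[[:space:]]*:[[:space:]]*\"\([^\"]*\)\".*/\1/p"
}

# Hypothetical helper. Usage: list_channel_ids SLACK_WORKSPACE_ID INCLUDE_INHERITED
# Prints one channel id per line, across all pages.
list_channel_ids() {
  page=
  while :; do
    # The page parameter is sent only once a cursor is known.
    body=$(curl -fsS -G \
      https://api.anthropic.com/v1/organizations/claude_tag/slack_channels \
      -H 'anthropic-version: 2026-10-21' \
      -H 'anthropic-beta: experimental-claude-tag-2026-10-21' \
      -H "Authorization: Bearer $ANTHROPIC_API_KEY" \
      -d "slack_workspace_id=$1" \
      -d "include_inherited=$2" \
      -d 'limit=100' \
      ${page:+--data-urlencode "page=$page"}) || return 1
    printf '%s\n' "$body" | json_strings id
    page=$(printf '%s\n' "$body" | json_strings next_page)
    # An empty cursor means next_page was null: this was the last page.
    [ -n "$page" ] || break
  done
}
```

For example, `list_channel_ids T0123ABCD false`. The cursor is URL-encoded because its contents are opaque.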

#### Headers

- `"anthropic-version": optional string`

  The version of the Claude API you want to use.

  Read more about versioning and our version history [here](https://platform.claude.com/docs/en/api/versioning?sdk=http).

- `"anthropic-beta": optional array of AnthropicBeta`

  This endpoint is in beta: requests must send `experimental-claude-tag-2026-10-21` in this header.

  - `string`

  - `"computer-use-2024-10-22"`

  - `"computer-use-2025-01-24"`

  - `"output-128k-2025-02-19"`

  - `"mcp-client-2025-04-04"`

  - `"mcp-client-2025-11-20"`

  - `"dev-full-thinking-2025-05-14"`

  - `"interleaved-thinking-2025-05-14"`

  - `"code-execution-2025-05-22"`

  - `"context-1m-2025-08-07"`

  - `"context-management-2025-06-27"`

  - `"model-context-window-exceeded-2025-08-26"`

  - `"fast-mode-2026-02-01"`

  - `"output-300k-2026-03-24"`

  - `"user-profiles-2026-03-24"`

  - `"user-profiles-2026-08-18"`

  - `"user-profiles-2026-09-04"`

  - `"advisor-tool-2026-03-01"`

  - `"managed-agents-2026-04-01"`

  - `"dreaming-2026-04-21"`

  - `"thinking-token-count-2026-05-13"`

  - `"server-side-fallback-2026-06-01"`

  - `"server-side-fallback-2026-07-01"`

  - `"fallback-credit-2026-06-01"`

  - `"fallback-credit-2026-07-01"`

  - `"agent-memory-2026-07-22"`

  - `"mid-conversation-tool-changes-2026-07-01"`

  - `"compact-2026-01-12"`

  - `"computer-use-2025-11-24"`

  - `"mcp-tunnels-2026-06-22"`

  - `"structured-outputs-2025-11-13"`

  - `"task-budgets-2026-03-13"`

  - `"thinking-display-updates-2026-08-18"`

  - `"mid-conversation-output-config-2026-07-01"`

  - `"thinking-binding-controls-2026-08-01"`

  - `"mid-conversation-system-clear-at-2026-08-21"`

  - `"compact-2026-09-04"`

  - `"inline-tools-2026-09-15"`

  - `"mcp-client-2026-09-15"`

  - `"ce-plugins-2026-09-01"`

  - `"spend-limit-reads-2026-09-26"`

  - `"telemetry-destinations-2026-08-11"`

  - `"webhooks-2026-10-07"`

  - `"admin-user-sign-out-2026-10-08"`

  - `"message-threads-2026-08-12"`

  - `"analytics-usage-cost-2026-08-24"`

  - `"experimental-claude-tag-2026-10-21"`

  - `"admin-ip-allowlist-2026-10-22"`

  - `"ce-claude-code-managed-settings-2026-10-06"`

  - `"ce-connectors-2026-09-16"`

  - `"ce-project-tags-2026-10-09"`

  - `"efs-2026-10-01"`

  - `"google-managed-data-controls-2026-09-01"`

  - `"mcp-client-2026-11-21"`

  - `"platform-efs-attestation-2026-11-05"`

  - `"resumption-2026-10-08"`

  - `"thinking-display-titles-2026-12-01"`

  - `"user-profiles-billing-2026-10-01"`

#### Returns

- `data: array of BetaClaudeTagSlackChannel`

  Channels on this page, newest first.

  - `type: "slack_channel"`

  - `id: string`

    The channel's identifier, starting with `slch_`. It stays the same while the channel is set up, with one exception: a channel that is not configured can get a new identifier. A channel that is removed and set up again also gets a new one. The old identifier then returns 404; look the channel up by its Slack identifiers to find the new one.

  - `created_at: string`

    Time the channel was set up, by whichever route. It stays the same as long as `id` does.

    format: date-time

  - `settings: BetaClaudeTagSettings`

    What the channel itself stores or, with `include_inherited`, what applies in it. `sources` says which.

    - `enabled: boolean or null`

      Whether Claude is on. The nearest settings level that sets it decides.

    - `environment_id: string or null`

      The environment Claude's sessions run in: the identifier of an environment, starting with `env_`, or of a self-hosted runner pool, starting with `ccpool_`. The nearest settings level that sets it decides.

    - `guest_policy: BetaClaudeTagGuestPolicy or null`

      What Claude does in a channel while a Slack guest is in it. The nearest settings level that sets it decides.

      - `BetaClaudeTagGuestPolicyAllow object`

        Claude answers in the channel.

        - `type: "allow"`

      - `BetaClaudeTagGuestPolicyRestrict object`

        Claude does not answer in the channel.

        - `type: "restrict"`

      - `BetaClaudeTagGuestPolicyChannelOnly object`

        Claude answers with only the Bundles attached to the channel itself.

        - `type: "channel_only"`

    - `instructions: string or null`

      Instructions for Claude. Instructions add up: the text from every settings level that sets them is joined, broadest level first.

    - `model: string or null`

      The model Claude uses: a model identifier or the name of a model line. The nearest settings level that sets it decides. When none does, Claude uses the product's default model.

    - `reply_mode: BetaClaudeTagReplyMode or null`

      How Claude takes part in the channel. Only a channel stores a reply mode, and no settings level passes one on, so it is always null on a workspace. Null on a channel means the channel stores none yet: Claude then follows the reply mode chosen in Slack if there is one, and `automatic` otherwise. A stored reply mode can be changed but never cleared.

      - `BetaClaudeTagReplyModeAutomatic object`

        Claude reads along and joins in when it can help, and pauses on its own in quiet or busy channels.

        - `type: "automatic"`

      - `BetaClaudeTagReplyModeMentionOnly object`

        Claude replies only when it is @-mentioned.

        - `type: "mention_only"`

      - `BetaClaudeTagReplyModeAlwaysAwake object`

        Like `automatic`, but Claude never pauses on its own. Available where it is enabled for the channel.

        - `type: "always_awake"`

      - `BetaClaudeTagReplyModeThread object`

        Every new top-level message in the channel gets its own reply from Claude, in a thread under it. Available where it is enabled for the channel, and only once Claude has been used in the channel.

        - `type: "thread"`

  - `slack: BetaClaudeTagSlackChannelIdentifiers`

    Slack's own identifiers for the channel.

    - `channel_id: string`

      Slack's identifier for the channel, starting with `C` or `G`, such as `C0456EFGH`.

      minLength: 2, maxLength: 32

    - `workspace_id: string`

      Slack's identifier for the workspace the channel is in, starting with `T`, such as `T0123ABCD`.

      minLength: 2, maxLength: 32

  - `sources: BetaClaudeTagSettingSources`

    For each setting, the settings level its value in `settings` comes from.

    - `enabled: BetaClaudeTagSettingSource or null`

      The settings level `enabled` comes from.

      - `BetaClaudeTagSlackChannelSettingSource object`

        The value comes from the addressed Slack channel itself.

        - `type: "slack_channel"`

        - `slack_channel_id: string`

          The channel's identifier, starting with `slch_`.

      - `BetaClaudeTagSlackWorkspaceSettingSource object`

        The value comes from a Slack workspace of the organization.

        - `type: "slack_workspace"`

        - `slack_workspace_id: string`

          The workspace's identifier, starting with `slws_`.

      - `BetaClaudeTagSlackParentChannelSettingSource object`

        The value comes from the channel that a code channel was started from. A parent channel contributes `instructions` and `environment_id` only.

        - `type: "slack_parent_channel"`

        - `slack_channel_id: string`

          The parent channel's identifier, starting with `slch_`.

      - `BetaClaudeTagSlackDefaultSettingSource object`

        The value comes from the organization's Slack defaults, which have no identifier.

        - `type: "slack_default"`

      - `BetaClaudeTagDefaultSettingSource object`

        No settings level sets a value, and the built-in default applies.

        - `type: "default"`

      - `BetaClaudeTagSlackGridChannelSettingSource object`

        The value comes from the addressed channel as it is set up under another workspace of its Enterprise Grid: a channel shared across the Grid keeps one Slack channel identifier in every workspace that sees it.

        - `type: "slack_grid_channel"`

        - `slack: BetaClaudeTagSlackChannelIdentifiers`

          Slack's own identifiers for the channel under that other workspace.

    - `environment_id: BetaClaudeTagSettingSource or null`

      The settings level `environment_id` comes from.

    - `guest_policy: BetaClaudeTagSettingSource or null`

      The settings level `guest_policy` comes from.

    - `instructions: array of BetaClaudeTagSettingSource`

      Every settings level that contributes text to `instructions`, broadest first, in the order their text is joined. Empty when none does.

      - `BetaClaudeTagSlackChannelSettingSource object`

        The value comes from the addressed Slack channel itself.

      - `BetaClaudeTagSlackWorkspaceSettingSource object`

        The value comes from a Slack workspace of the organization.

      - `BetaClaudeTagSlackParentChannelSettingSource object`

        The value comes from the channel that a code channel was started from. A parent channel contributes `instructions` and `environment_id` only.

      - `BetaClaudeTagSlackDefaultSettingSource object`

        The value comes from the organization's Slack defaults, which have no identifier.

      - `BetaClaudeTagDefaultSettingSource object`

        No settings level sets a value, and the built-in default applies.

      - `BetaClaudeTagSlackGridChannelSettingSource object`

        The value comes from the addressed channel as it is set up under another workspace of its Enterprise Grid: a channel shared across the Grid keeps one Slack channel identifier in every workspace that sees it.

    - `model: BetaClaudeTagSettingSource or null`

      The settings level `model` comes from.

    - `reply_mode: BetaClaudeTagSettingSource or null`

      The settings level `reply_mode` comes from: the channel, when it stores one. With `include_inherited=true` and no stored mode, it is `default`.

  - `updated_at: string`

    Time Claude Tag's record of the channel last changed. It moves on every change to a setting, and it can also move when data that no response includes changes. A later value therefore means the channel should be read again, not that a setting changed. Attaching or detaching a Bundle does not by itself move it.

    format: date-time

- `next_page: string or null`

  Cursor for the next page. Null on the last page.
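Since `updated_at` can move without a setting changing, a client that caches channels has to compare the settings too. The sketch below assumes the caller keeps the previous `updated_at` and the channel's stored `settings`, serialized the same way each time; `channel_change` and its labels are hypothetical.

```bash
# Hypothetical helper.
# Usage: channel_change OLD_UPDATED_AT NEW_UPDATED_AT OLD_SETTINGS NEW_SETTINGS
# Assumption: both settings arguments use the same serialization, so string
# equality means the stored settings are equal.
channel_change() {
  if [ "$1" = "$2" ]; then
    echo unchanged          # The record did not move.
  elif [ "$3" = "$4" ]; then
    echo touched            # The record moved, but no setting differs.
  else
    echo settings-changed   # The record moved and a setting differs.
  fi
}

# The second timestamp is made up for the example.
channel_change 2019-12-27T18:11:19.117Z 2019-12-28T09:00:00.000Z \
  '{"enabled":true}' '{"enabled":true}'
# prints: touched
```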

#### Errors

Any method can also return the general [HTTP errors](https://platform.claude.com/docs/en/api/errors?sdk=http).

Each code below is the value of `error.details.error_code` in the response body.

- `api_key_scope_missing` (HTTP status 403)

  The API key lacks the scope the request needs: `read:claude_tag` for a read, `write:claude_tag` for a change.

- `claude_tag_writes_not_enabled` (HTTP status 403)

  Changes through the Claude Tag API are not enabled for the organization.

- `compliance_configuration_restricted` (HTTP status 403)

  The organization's compliance configuration does not let Claude Tag store anything new.

- `organization_level_scoped_api_key_required` (HTTP status 403)

  The credential is not a scoped API key bound at the organization level.

#### Example

```bash
curl -G https://api.anthropic.com/v1/organizations/claude_tag/slack_channels \
    -H 'anthropic-version: 2026-10-21' \
    -H 'anthropic-beta: experimental-claude-tag-2026-10-21' \
    -H "Authorization: Bearer $ANTHROPIC_API_KEY" \
    -d 'slack_workspace_id=slack_workspace_id'
```

##### Response (200)

```json
{
  "data": [
    {
      "id": "id",
      "created_at": "2019-12-27T18:11:19.117Z",
      "settings": {
        "enabled": true,
        "environment_id": "environment_id",
        "guest_policy": {
          "type": "allow"
        },
        "instructions": "instructions",
        "model": "model",
        "reply_mode": {
          "type": "automatic"
        }
      },
      "slack": {
        "channel_id": "C0456EFGH",
        "workspace_id": "T0123ABCD"
      },
      "sources": {
        "enabled": {
          "slack_channel_id": "slack_channel_id",
          "type": "slack_channel"
        },
        "environment_id": {
          "slack_channel_id": "slack_channel_id",
          "type": "slack_channel"
        },
        "guest_policy": {
          "slack_channel_id": "slack_channel_id",
          "type": "slack_channel"
        },
        "instructions": [
          {
            "slack_channel_id": "slack_channel_id",
            "type": "slack_channel"
          }
        ],
        "model": {
          "slack_channel_id": "slack_channel_id",
          "type": "slack_channel"
        },
        "reply_mode": {
          "slack_channel_id": "slack_channel_id",
          "type": "slack_channel"
        }
      },
      "type": "slack_channel",
      "updated_at": "2019-12-27T18:11:19.117Z"
    }
  ],
  "next_page": "next_page"
}
```

### Get Slack Channel

**GET** `/v1/organizations/claude_tag/slack_channels/{id}`

Get one Slack channel and its settings.

By default, `settings` holds what the channel itself stores: a null setting is not set on the channel and is inherited. With `include_inherited=true`, `settings` holds what applies in the channel once the settings levels above it are taken into account. If one of those levels cannot be read, the request fails with 503 rather than resolve without it.

Either way, `sources` names the settings level each value comes from. Use the source, not whether the value is null, to tell the channel's own value from an inherited one.
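
The two reads differ only in `include_inherited`, and the resolved read can fail with 503. A minimal sketch of both, assuming a 503 is worth retrying a few times; the function name `get_channel`, the three attempts and the delays are hypothetical choices.

```bash
# Hypothetical helper: get_channel ID [true|false]
# Prints the response body and succeeds only on HTTP 200.
get_channel() {
  id=$1
  inherited=${2:-false}
  # Assumption: three attempts with a growing delay suit a 503.
  for attempt in 1 2 3; do
    # -w appends the HTTP status on its own line after the body.
    response=$(curl -sS -G "https://api.anthropic.com/v1/organizations/claude_tag/slack_channels/$id" \
      -H 'anthropic-version: 2026-10-21' \
      -H 'anthropic-beta: experimental-claude-tag-2026-10-21' \
      -H "Authorization: Bearer $ANTHROPIC_API_KEY" \
      -d "include_inherited=$inherited" \
      -w '\n%{http_code}') || return 1
    http_status=$(printf '%s\n' "$response" | tail -n 1)
    if [ "$http_status" != 503 ]; then break; fi
    if [ "$attempt" -lt 3 ]; then sleep "$attempt"; fi
  done
  # Drop the status line and print the body.
  printf '%s\n' "$response" | sed '$d'
  [ "$http_status" = 200 ]
}
```

`get_channel "$ID"` returns what the channel stores, and `get_channel "$ID" true` returns what applies in it.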

#### Path parameters

- `id: string`

  The channel's identifier, starting with `slch_`.

#### Query parameters

- `include_inherited: optional boolean`

  When `true`, `settings` holds what applies in the channel once the settings levels above it are taken into account, and every member of `sources` names the level a value comes from. When `false` or left out, `settings` holds what the channel itself stores.

#### Headers

- `"anthropic-version": optional string`

  The version of the Claude API you want to use.

  Read more about [versioning and our version history](https://platform.claude.com/docs/en/api/versioning?sdk=http).

- `"anthropic-beta": optional array of AnthropicBeta`

  This endpoint is in beta: requests must send `experimental-claude-tag-2026-10-21` in this header.

  - `string`

  - `"computer-use-2024-10-22"`

  - `"computer-use-2025-01-24"`

  - `"output-128k-2025-02-19"`

  - `"mcp-client-2025-04-04"`

  - `"mcp-client-2025-11-20"`

  - `"dev-full-thinking-2025-05-14"`

  - `"interleaved-thinking-2025-05-14"`

  - `"code-execution-2025-05-22"`

  - `"context-1m-2025-08-07"`

  - `"context-management-2025-06-27"`

  - `"model-context-window-exceeded-2025-08-26"`

  - `"fast-mode-2026-02-01"`

  - `"output-300k-2026-03-24"`

  - `"user-profiles-2026-03-24"`

  - `"user-profiles-2026-08-18"`

  - `"user-profiles-2026-09-04"`

  - `"advisor-tool-2026-03-01"`

  - `"managed-agents-2026-04-01"`

  - `"dreaming-2026-04-21"`

  - `"thinking-token-count-2026-05-13"`

  - `"server-side-fallback-2026-06-01"`

  - `"server-side-fallback-2026-07-01"`

  - `"fallback-credit-2026-06-01"`

  - `"fallback-credit-2026-07-01"`

  - `"agent-memory-2026-07-22"`

  - `"mid-conversation-tool-changes-2026-07-01"`

  - `"compact-2026-01-12"`

  - `"computer-use-2025-11-24"`

  - `"mcp-tunnels-2026-06-22"`

  - `"structured-outputs-2025-11-13"`

  - `"task-budgets-2026-03-13"`

  - `"thinking-display-updates-2026-08-18"`

  - `"mid-conversation-output-config-2026-07-01"`

  - `"thinking-binding-controls-2026-08-01"`

  - `"mid-conversation-system-clear-at-2026-08-21"`

  - `"compact-2026-09-04"`

  - `"inline-tools-2026-09-15"`

  - `"mcp-client-2026-09-15"`

  - `"ce-plugins-2026-09-01"`

  - `"spend-limit-reads-2026-09-26"`

  - `"telemetry-destinations-2026-08-11"`

  - `"webhooks-2026-10-07"`

  - `"admin-user-sign-out-2026-10-08"`

  - `"message-threads-2026-08-12"`

  - `"analytics-usage-cost-2026-08-24"`

  - `"experimental-claude-tag-2026-10-21"`

  - `"admin-ip-allowlist-2026-10-22"`

  - `"ce-claude-code-managed-settings-2026-10-06"`

  - `"ce-connectors-2026-09-16"`

  - `"ce-project-tags-2026-10-09"`

  - `"efs-2026-10-01"`

  - `"google-managed-data-controls-2026-09-01"`

  - `"mcp-client-2026-11-21"`

  - `"platform-efs-attestation-2026-11-05"`

  - `"resumption-2026-10-08"`

  - `"thinking-display-titles-2026-12-01"`

  - `"user-profiles-billing-2026-10-01"`

#### Returns

- `BetaClaudeTagSlackChannel object`

  A Slack channel set up for Claude Tag, with the settings it stores or, with `include_inherited`, the settings that apply in it.

  - `type: "slack_channel"`

  - `id: string`

    The channel's identifier, starting with `slch_`. It stays the same for as long as the channel is set up, with one exception: a channel that is not configured can get a new one. A channel that is removed and set up again also gets a new one. The old identifier keeps returning 404; look the channel up by its Slack identifiers to find the new one.

  - `created_at: string`

    Time the channel was set up, however that happened. It stays the same for as long as `id` does.

    format: date-time

  - `settings: BetaClaudeTagSettings`

    What the channel itself stores or, with `include_inherited`, what applies in it. `sources` says which.

    - `enabled: boolean or null`

      Whether Claude is on. The nearest settings level that sets it decides.

    - `environment_id: string or null`

      The environment Claude's sessions run in: the identifier of an environment, starting with `env_`, or of a self-hosted runner pool, starting with `ccpool_`. The nearest settings level that sets it decides.

    - `guest_policy: BetaClaudeTagGuestPolicy or null`

      What Claude does in a channel while a Slack guest is in it. The nearest settings level that sets it decides.

      - `BetaClaudeTagGuestPolicyAllow object`

        Claude answers in the channel.

        - `type: "allow"`

      - `BetaClaudeTagGuestPolicyRestrict object`

        Claude does not answer in the channel.

        - `type: "restrict"`

      - `BetaClaudeTagGuestPolicyChannelOnly object`

        Claude answers with only the Bundles attached to the channel itself.

        - `type: "channel_only"`

    - `instructions: string or null`

      Instructions for Claude. Instructions add up: the text from every settings level that sets them is joined, broadest first.

    - `model: string or null`

      The model Claude uses: a model identifier or the name of a model line. The nearest settings level that sets it decides. When none does, Claude uses the product's default model.

    - `reply_mode: BetaClaudeTagReplyMode or null`

      How Claude takes part in the channel. Only a channel stores a reply mode, and no settings level passes one on, so it is always null on a workspace. Null on a channel means the channel stores none yet: Claude then follows the reply mode chosen in Slack if there is one, and `automatic` otherwise. A stored reply mode can be changed but never cleared.

      - `BetaClaudeTagReplyModeAutomatic object`

        Claude reads along and joins in when it can help, and pauses on its own in quiet or busy channels.

        - `type: "automatic"`

      - `BetaClaudeTagReplyModeMentionOnly object`

        Claude replies only when it is @-mentioned.

        - `type: "mention_only"`

      - `BetaClaudeTagReplyModeAlwaysAwake object`

        Like `automatic`, but Claude never pauses on its own. Available where it is enabled for the channel.

        - `type: "always_awake"`

      - `BetaClaudeTagReplyModeThread object`

        Every new top-level message in the channel gets its own reply from Claude, in a thread under it. Available where it is enabled for the channel, and only once Claude has been used in the channel.

        - `type: "thread"`

  - `slack: BetaClaudeTagSlackChannelIdentifiers`

    Slack's own identifiers for the channel.

    - `channel_id: string`

      Slack's identifier for the channel, starting with `C` or `G`, such as `C0456EFGH`.

      minLength: 2, maxLength: 32

    - `workspace_id: string`

      Slack's identifier for the workspace the channel is in, starting with `T`, such as `T0123ABCD`.

      minLength: 2, maxLength: 32

  - `sources: BetaClaudeTagSettingSources`

    For each setting, the settings level its value in `settings` comes from.

    - `enabled: BetaClaudeTagSettingSource or null`

      The settings level `enabled` comes from.

      - `BetaClaudeTagSlackChannelSettingSource object`

        The value comes from the addressed Slack channel itself.

        - `type: "slack_channel"`

        - `slack_channel_id: string`

          The channel's identifier, starting with `slch_`.

      - `BetaClaudeTagSlackWorkspaceSettingSource object`

        The value comes from a Slack workspace of the organization.

        - `type: "slack_workspace"`

        - `slack_workspace_id: string`

          The workspace's identifier, starting with `slws_`.

      - `BetaClaudeTagSlackParentChannelSettingSource object`

        The value comes from the channel that a code channel was started from. A parent channel contributes `instructions` and `environment_id` only.

        - `type: "slack_parent_channel"`

        - `slack_channel_id: string`

          The parent channel's identifier, starting with `slch_`.

      - `BetaClaudeTagSlackDefaultSettingSource object`

        The value comes from the organization's Slack defaults, which have no identifier.

        - `type: "slack_default"`

      - `BetaClaudeTagDefaultSettingSource object`

        No settings level sets a value, and the built-in default applies.

        - `type: "default"`

      - `BetaClaudeTagSlackGridChannelSettingSource object`

        The value comes from the addressed channel as it is set up under another workspace of its Enterprise Grid: a channel shared across the Grid keeps one Slack channel identifier in every workspace that sees it.

        - `type: "slack_grid_channel"`

        - `slack: BetaClaudeTagSlackChannelIdentifiers`

          Slack's own identifiers for the channel under that other workspace.

    - `environment_id: BetaClaudeTagSettingSource or null`

      The settings level `environment_id` comes from.

    - `guest_policy: BetaClaudeTagSettingSource or null`

      The settings level `guest_policy` comes from.

    - `instructions: array of BetaClaudeTagSettingSource`

      Every settings level that contributes text to `instructions`, broadest first, in the order their text is joined. Empty when none does.

      - `BetaClaudeTagSlackChannelSettingSource object`

        The value comes from the addressed Slack channel itself.

      - `BetaClaudeTagSlackWorkspaceSettingSource object`

        The value comes from a Slack workspace of the organization.

      - `BetaClaudeTagSlackParentChannelSettingSource object`

        The value comes from the channel that a code channel was started from. A parent channel contributes `instructions` and `environment_id` only.

      - `BetaClaudeTagSlackDefaultSettingSource object`

        The value comes from the organization's Slack defaults, which have no identifier.

      - `BetaClaudeTagDefaultSettingSource object`

        No settings level sets a value, and the built-in default applies.

      - `BetaClaudeTagSlackGridChannelSettingSource object`

        The value comes from the addressed channel as it is set up under another workspace of its Enterprise Grid: a channel shared across the Grid keeps one Slack channel identifier in every workspace that sees it.

    - `model: BetaClaudeTagSettingSource or null`

      The settings level `model` comes from.

    - `reply_mode: BetaClaudeTagSettingSource or null`

      The settings level `reply_mode` comes from. This is the channel when the channel stores a mode. With `include_inherited=true` and no stored mode, it is `default`.

  - `updated_at: string`

    Time Claude Tag's record of the channel last changed. It moves on every change to a setting, and it can also move when data that no response includes changes. A later value therefore means the channel should be read again, not that a setting changed. Attaching or detaching a Bundle does not by itself move it.

    format: date-time
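
The fields above resolve in two ways: most take the value of the nearest level that sets them, while `instructions` joins the text of every level. A local sketch of both rules, not the service's implementation. It uses three levels (channel, workspace, Slack defaults), an empty string for "not set" and a blank line between joined texts; both function names are hypothetical.

```bash
# Hypothetical helper: arguments run nearest level first; the first set value wins.
nearest_value() {
  for value in "$@"; do
    if [ -n "$value" ]; then
      printf '%s\n' "$value"
      return 0
    fi
  done
  # No level sets a value, so the built-in default applies.
  echo default
}

# Hypothetical helper: arguments run broadest level first; every set text is kept.
join_instructions() {
  sep=''
  for text in "$@"; do
    [ -n "$text" ] || continue
    # Texts are separated by a blank line.
    printf '%b%s\n' "$sep" "$text"
    sep='\n'
  done
}

# enabled: channel unset, workspace false, Slack defaults true
nearest_value '' false true   # prints: false

# instructions: Slack defaults set, workspace unset, channel set
join_instructions 'Be brief.' '' 'Answer in English.'
```

In practice, a read with `include_inherited=true` returns the resolved values, including those from parent and Enterprise Grid channels, which this sketch leaves out.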

#### Errors

Any method can also return the general [HTTP errors](https://platform.claude.com/docs/en/api/errors?sdk=http).

Each code below is the value of `error.details.error_code` in the response body.

- `api_key_scope_missing` (HTTP status 403)

  The API key lacks the scope the request needs: `read:claude_tag` for a read, `write:claude_tag` for a change.

- `claude_tag_writes_not_enabled` (HTTP status 403)

  Changes through the Claude Tag API are not enabled for the organization.

- `compliance_configuration_restricted` (HTTP status 403)

  The organization's compliance configuration does not let Claude Tag store anything new.

- `organization_level_scoped_api_key_required` (HTTP status 403)

  The credential is not a scoped API key that is bound at the organization level.

#### Example

```bash
curl "https://api.anthropic.com/v1/organizations/claude_tag/slack_channels/$ID" \
    -H 'anthropic-version: 2026-10-21' \
    -H 'anthropic-beta: experimental-claude-tag-2026-10-21' \
    -H "Authorization: Bearer $ANTHROPIC_API_KEY"
```

##### Response (200)

```json
{
  "id": "id",
  "created_at": "2019-12-27T18:11:19.117Z",
  "settings": {
    "enabled": true,
    "environment_id": "environment_id",
    "guest_policy": {
      "type": "allow"
    },
    "instructions": "instructions",
    "model": "model",
    "reply_mode": {
      "type": "automatic"
    }
  },
  "slack": {
    "channel_id": "C0456EFGH",
    "workspace_id": "T0123ABCD"
  },
  "sources": {
    "enabled": {
      "slack_channel_id": "slack_channel_id",
      "type": "slack_channel"
    },
    "environment_id": {
      "slack_channel_id": "slack_channel_id",
      "type": "slack_channel"
    },
    "guest_policy": {
      "slack_channel_id": "slack_channel_id",
      "type": "slack_channel"
    },
    "instructions": [
      {
        "slack_channel_id": "slack_channel_id",
        "type": "slack_channel"
      }
    ],
    "model": {
      "slack_channel_id": "slack_channel_id",
      "type": "slack_channel"
    },
    "reply_mode": {
      "slack_channel_id": "slack_channel_id",
      "type": "slack_channel"
    }
  },
  "type": "slack_channel",
  "updated_at": "2019-12-27T18:11:19.117Z"
}
```
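
Because `updated_at` can move without any visible change, a caller that caches this response may want to compare the rest of the body as well. A minimal sketch, assuming both bodies come from the same kind of read with the same key order and formatting; the function names and the three labels are hypothetical.

```bash
# Hypothetical helper: print the body without its updated_at field.
without_updated_at() {
  printf '%s\n' "$1" | sed 's/"updated_at": *"[^"]*"//'
}

# Hypothetical helper: compare_reads OLD_BODY NEW_BODY
# Assumption: both bodies use the same key order and formatting.
compare_reads() {
  if [ "$(without_updated_at "$1")" != "$(without_updated_at "$2")" ]; then
    echo changed    # a field other than updated_at differs
  elif [ "$1" != "$2" ]; then
    echo touched    # only updated_at differs
  else
    echo unchanged
  fi
}

compare_reads '{"model": "a", "updated_at": "t1"}' '{"model": "a", "updated_at": "t2"}'
# prints: touched
```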

### Update Slack Channel

**POST** `/v1/organizations/claude_tag/slack_channels/{id}`

Change the settings a Slack channel stores. The update is partial: a setting left out is unchanged, and a setting sent as null is cleared, so the channel inherits it. The exception is `reply_mode`, which null never clears. If any value is refused, no setting in the request is stored. A group direct message takes no settings and returns 400.
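
A single request can set one value, clear another and leave the rest alone. A minimal sketch using the documented headers; both function names are hypothetical.

```bash
# Hypothetical helper: update_channel_settings ID SETTINGS_JSON
update_channel_settings() {
  # Sending -d makes curl use POST.
  curl -fsS "https://api.anthropic.com/v1/organizations/claude_tag/slack_channels/$1" \
    -H 'Content-Type: application/json' \
    -H 'anthropic-version: 2026-10-21' \
    -H 'anthropic-beta: experimental-claude-tag-2026-10-21' \
    -H "Authorization: Bearer $ANTHROPIC_API_KEY" \
    -d "{\"settings\": $2}"
}

# Hypothetical helper: set enabled, clear model so it is inherited,
# and leave every setting that is not sent unchanged.
enable_and_inherit_model() {
  update_channel_settings "$1" '{"enabled": true, "model": null}'
}
```

Run it as `enable_and_inherit_model "$ID"`. Sending related changes together means they are stored together or not at all.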

#### Path parameters

- `id: string`

  The channel's identifier, starting with `slch_`.

#### Headers

- `"anthropic-version": optional string`

  The version of the Claude API you want to use.

  Read more about [versioning and our version history](https://platform.claude.com/docs/en/api/versioning?sdk=http).

- `"anthropic-beta": optional array of AnthropicBeta`

  This endpoint is in beta: requests must send `experimental-claude-tag-2026-10-21` in this header.

  - `string`

  - `"computer-use-2024-10-22"`

  - `"computer-use-2025-01-24"`

  - `"output-128k-2025-02-19"`

  - `"mcp-client-2025-04-04"`

  - `"mcp-client-2025-11-20"`

  - `"dev-full-thinking-2025-05-14"`

  - `"interleaved-thinking-2025-05-14"`

  - `"code-execution-2025-05-22"`

  - `"context-1m-2025-08-07"`

  - `"context-management-2025-06-27"`

  - `"model-context-window-exceeded-2025-08-26"`

  - `"fast-mode-2026-02-01"`

  - `"output-300k-2026-03-24"`

  - `"user-profiles-2026-03-24"`

  - `"user-profiles-2026-08-18"`

  - `"user-profiles-2026-09-04"`

  - `"advisor-tool-2026-03-01"`

  - `"managed-agents-2026-04-01"`

  - `"dreaming-2026-04-21"`

  - `"thinking-token-count-2026-05-13"`

  - `"server-side-fallback-2026-06-01"`

  - `"server-side-fallback-2026-07-01"`

  - `"fallback-credit-2026-06-01"`

  - `"fallback-credit-2026-07-01"`

  - `"agent-memory-2026-07-22"`

  - `"mid-conversation-tool-changes-2026-07-01"`

  - `"compact-2026-01-12"`

  - `"computer-use-2025-11-24"`

  - `"mcp-tunnels-2026-06-22"`

  - `"structured-outputs-2025-11-13"`

  - `"task-budgets-2026-03-13"`

  - `"thinking-display-updates-2026-08-18"`

  - `"mid-conversation-output-config-2026-07-01"`

  - `"thinking-binding-controls-2026-08-01"`

  - `"mid-conversation-system-clear-at-2026-08-21"`

  - `"compact-2026-09-04"`

  - `"inline-tools-2026-09-15"`

  - `"mcp-client-2026-09-15"`

  - `"ce-plugins-2026-09-01"`

  - `"spend-limit-reads-2026-09-26"`

  - `"telemetry-destinations-2026-08-11"`

  - `"webhooks-2026-10-07"`

  - `"admin-user-sign-out-2026-10-08"`

  - `"message-threads-2026-08-12"`

  - `"analytics-usage-cost-2026-08-24"`

  - `"experimental-claude-tag-2026-10-21"`

  - `"admin-ip-allowlist-2026-10-22"`

  - `"ce-claude-code-managed-settings-2026-10-06"`

  - `"ce-connectors-2026-09-16"`

  - `"ce-project-tags-2026-10-09"`

  - `"efs-2026-10-01"`

  - `"google-managed-data-controls-2026-09-01"`

  - `"mcp-client-2026-11-21"`

  - `"platform-efs-attestation-2026-11-05"`

  - `"resumption-2026-10-08"`

  - `"thinking-display-titles-2026-12-01"`

  - `"user-profiles-billing-2026-10-01"`

#### Body parameters

- `settings: BetaClaudeTagSettingsUpdate`

  The settings to change.

  - `enabled: optional boolean or null`

    Whether Claude is on. `true` on a channel turns Claude on in it even when its workspace stores `false`. Null clears it.

  - `environment_id: optional string or null`

    The environment Claude's sessions run in: the identifier of an active environment of the organization, starting with `env_`, or of a self-hosted runner pool of the organization that every member may use, starting with `ccpool_`. Null clears it.

    minLength: 1, maxLength: 64

  - `guest_policy: optional BetaClaudeTagGuestPolicy or null`

    What Claude does in a channel while a Slack guest is in it. Null clears it.

    - `BetaClaudeTagGuestPolicyAllow object`

      Claude answers in the channel.

      - `type: "allow"`

    - `BetaClaudeTagGuestPolicyRestrict object`

      Claude does not answer in the channel.

      - `type: "restrict"`

    - `BetaClaudeTagGuestPolicyChannelOnly object`

      Claude answers with only the Bundles attached to the channel itself.

      - `type: "channel_only"`

  - `instructions: optional string or null`

    Instructions for Claude, up to 8,192 characters after leading and trailing white space is trimmed. Null or blank text clears them.

  - `model: optional string or null`

    The model Claude uses: the identifier of a model, or the name of a model line, that the organization is entitled to for Claude Tag. Null clears it.

    minLength: 1, maxLength: 128

  - `reply_mode: optional BetaClaudeTagReplyMode or null`

    How Claude takes part in the channel: `automatic`, `mention_only`, `always_awake` or `thread`. Only a channel takes a reply mode: a workspace update that sends a value is refused, and one that sends null changes nothing.

    Null never clears it, because a stored reply mode can be changed but never cleared. Sent to a channel that stores none, null changes nothing; sent to a channel that stores one, it is refused. To get Claude's default behavior, send `automatic`.

    - `BetaClaudeTagReplyModeAutomatic object`

      Claude reads along and joins in when it can help, and pauses on its own in quiet or busy channels.

      - `type: "automatic"`

    - `BetaClaudeTagReplyModeMentionOnly object`

      Claude replies only when it is @-mentioned.

      - `type: "mention_only"`

    - `BetaClaudeTagReplyModeAlwaysAwake object`

      Like `automatic`, but Claude never pauses on its own. Available where it is enabled for the channel.

      - `type: "always_awake"`

    - `BetaClaudeTagReplyModeThread object`

      Every new top-level message in the channel gets its own reply from Claude, in a thread under it. Available where it is enabled for the channel, and only once Claude has been used in the channel.

      - `type: "thread"`

#### Returns

- `BetaClaudeTagSlackChannel object`

  A Slack channel set up for Claude Tag, with the settings it stores or, with `include_inherited`, the settings that apply in it.

  - `type: "slack_channel"`

  - `id: string`

    The channel's identifier, starting with `slch_`. It stays the same for as long as the channel is set up, with one exception: a channel that is not configured can get a new one. A channel that is removed and set up again also gets a new one. The old identifier keeps returning 404; look the channel up by its Slack identifiers to find the new one.

  - `created_at: string`

    Time the channel was set up, however that happened. It stays the same for as long as `id` does.

    format: date-time

  - `settings: BetaClaudeTagSettings`

    What the channel itself stores or, with `include_inherited`, what applies in it. `sources` says which.

    - `enabled: boolean or null`

      Whether Claude is on. The nearest settings level that sets it decides.

    - `environment_id: string or null`

      The environment Claude's sessions run in: the identifier of an environment, starting with `env_`, or of a self-hosted runner pool, starting with `ccpool_`. The nearest settings level that sets it decides.

    - `guest_policy: BetaClaudeTagGuestPolicy or null`

      What Claude does in a channel while a Slack guest is in it. The nearest settings level that sets it decides.

      - `BetaClaudeTagGuestPolicyAllow object`

        Claude answers in the channel.

        - `type: "allow"`

      - `BetaClaudeTagGuestPolicyRestrict object`

        Claude does not answer in the channel.

        - `type: "restrict"`

      - `BetaClaudeTagGuestPolicyChannelOnly object`

        Claude answers with only the Bundles attached to the channel itself.

        - `type: "channel_only"`

    - `instructions: string or null`

      Instructions for Claude. Instructions add up: the text from every settings level that sets them is joined, broadest first.

    - `model: string or null`

      The model Claude uses: a model identifier or the name of a model line. The nearest settings level that sets it decides. When none does, Claude uses the product's default model.

    - `reply_mode: BetaClaudeTagReplyMode or null`

      How Claude takes part in the channel. Only a channel stores a reply mode, and no settings level passes one on, so it is always null on a workspace. Null on a channel means the channel stores none yet: Claude then follows the reply mode chosen in Slack if there is one, and `automatic` otherwise. A stored reply mode can be changed but never cleared.

      - `BetaClaudeTagReplyModeAutomatic object`

        Claude reads along and joins in when it can help, and pauses on its own in quiet or busy channels.

        - `type: "automatic"`

      - `BetaClaudeTagReplyModeMentionOnly object`

        Claude replies only when it is @-mentioned.

        - `type: "mention_only"`

      - `BetaClaudeTagReplyModeAlwaysAwake object`

        Like `automatic`, but Claude never pauses on its own. Available where it is enabled for the channel.

        - `type: "always_awake"`

      - `BetaClaudeTagReplyModeThread object`

        Every new top-level message in the channel gets its own reply from Claude, in a thread under it. Available where it is enabled for the channel, and only once Claude has been used in the channel.

        - `type: "thread"`

  - `slack: BetaClaudeTagSlackChannelIdentifiers`

    Slack's own identifiers for the channel.

    - `channel_id: string`

      Slack's identifier for the channel, starting with `C` or `G`, such as `C0456EFGH`.

      minLength: 2, maxLength: 32

    - `workspace_id: string`

      Slack's identifier for the workspace the channel is in, starting with `T`, such as `T0123ABCD`.

      minLength: 2, maxLength: 32

  - `sources: BetaClaudeTagSettingSources`

    For each setting, the settings level its value in `settings` comes from.

    - `enabled: BetaClaudeTagSettingSource or null`

      The settings level `enabled` comes from.

      - `BetaClaudeTagSlackChannelSettingSource object`

        The value comes from the addressed Slack channel itself.

        - `type: "slack_channel"`

        - `slack_channel_id: string`

          The channel's identifier, starting with `slch_`.

      - `BetaClaudeTagSlackWorkspaceSettingSource object`

        The value comes from a Slack workspace of the organization.

        - `type: "slack_workspace"`

        - `slack_workspace_id: string`

          The workspace's identifier, starting with `slws_`.

      - `BetaClaudeTagSlackParentChannelSettingSource object`

        The value comes from the channel that a code channel was started from. A parent channel contributes `instructions` and `environment_id` only.

        - `type: "slack_parent_channel"`

        - `slack_channel_id: string`

          The parent channel's identifier, starting with `slch_`.

      - `BetaClaudeTagSlackDefaultSettingSource object`

        The value comes from the organization's Slack defaults, which have no identifier.

        - `type: "slack_default"`

      - `BetaClaudeTagDefaultSettingSource object`

        No settings level sets a value, and the built-in default applies.

        - `type: "default"`

      - `BetaClaudeTagSlackGridChannelSettingSource object`

        The value comes from the addressed channel as it is set up under another workspace of its Enterprise Grid: a channel shared across the Grid keeps one Slack channel identifier in every workspace that sees it.

        - `type: "slack_grid_channel"`

        - `slack: BetaClaudeTagSlackChannelIdentifiers`

          Slack's own identifiers for the channel under that other workspace.

    - `environment_id: BetaClaudeTagSettingSource or null`

      The settings level `environment_id` comes from.

    - `guest_policy: BetaClaudeTagSettingSource or null`

      The settings level `guest_policy` comes from.

    - `instructions: array of BetaClaudeTagSettingSource`

      Every settings level that contributes text to `instructions`, broadest first, in the order their text is joined. Empty when none does.

      - `BetaClaudeTagSlackChannelSettingSource object`

        The value comes from the addressed Slack channel itself.

      - `BetaClaudeTagSlackWorkspaceSettingSource object`

        The value comes from a Slack workspace of the organization.

      - `BetaClaudeTagSlackParentChannelSettingSource object`

        The value comes from the channel that a code channel was started from. A parent channel contributes `instructions` and `environment_id` only.

      - `BetaClaudeTagSlackDefaultSettingSource object`

        The value comes from the organization's Slack defaults, which have no identifier.

      - `BetaClaudeTagDefaultSettingSource object`

        No settings level sets a value, and the built-in default applies.

      - `BetaClaudeTagSlackGridChannelSettingSource object`

        The value comes from the addressed channel as it is set up under another workspace of its Enterprise Grid: a channel shared across the Grid keeps one Slack channel identifier in every workspace that sees it.

    - `model: BetaClaudeTagSettingSource or null`

      The settings level `model` comes from.

    - `reply_mode: BetaClaudeTagSettingSource or null`

      The settings level `reply_mode` comes from. This is the channel when the channel stores a mode. With `include_inherited=true` and no stored mode, it is `default`.

  - `updated_at: string`

    Time Claude Tag's record of the channel last changed. It moves on every change to a setting, and it can also move when data that no response includes changes. A later value therefore means the channel should be read again, not that a setting changed. Attaching or detaching a Bundle does not by itself move it.

    format: date-time

#### Errors

Any method can also return the general [HTTP errors](https://platform.claude.com/docs/en/api/errors?sdk=http).

Each code below is the value of `error.details.error_code` in the response body.

- `api_key_scope_missing` (HTTP status 403)

  The API key lacks the scope the request needs: `read:claude_tag` for a read, `write:claude_tag` for a change.

- `claude_tag_writes_not_enabled` (HTTP status 403)

  Changes through the Claude Tag API are not enabled for the organization.

- `compliance_configuration_restricted` (HTTP status 403)

  The organization's compliance configuration does not let Claude Tag store anything new.

- `organization_level_scoped_api_key_required` (HTTP status 403)

  The credential is not a scoped API key that is bound at the organization level.

- `environment_not_found` (HTTP status 404)

  `settings.environment_id` names no Environment within the organization's reach.

- `slack_channel_set_up_environment_not_found` (HTTP status 404)

  `settings.environment_id` names no Environment within the organization's reach, and the request had already set the channel up. The channel stays set up with every setting unset.

- `slack_channel_set_up_settings_conflict` (HTTP status 409)

  The request set the channel up, and something else then changed or removed the channel. Nothing in `settings` was stored.
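
The last three codes leave the channel in different states, so they suggest different next steps. A minimal sketch of one possible mapping; the function name `update_recovery` and the suggested steps are assumptions drawn from the descriptions above, not prescribed behavior.

```bash
# Hypothetical helper: map an update's error_code to a suggested next step.
# Assumption: these steps are one reasonable recovery policy, not the only one.
update_recovery() {
  case $1 in
    environment_not_found)
      echo 'fix environment_id and resend' ;;
    slack_channel_set_up_environment_not_found)
      # The channel now exists with every setting unset.
      echo 'fix environment_id and resend all settings' ;;
    slack_channel_set_up_settings_conflict)
      # Something else changed or removed the channel; nothing was stored.
      echo 'read the channel again before retrying' ;;
    *)
      echo 'do not retry automatically' ;;
  esac
}

update_recovery slack_channel_set_up_settings_conflict
# prints: read the channel again before retrying
```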

#### Example

```bash
curl "https://api.anthropic.com/v1/organizations/claude_tag/slack_channels/$ID" \
    -H 'Content-Type: application/json' \
    -H 'anthropic-version: 2026-10-21' \
    -H 'anthropic-beta: experimental-claude-tag-2026-10-21' \
    -H "Authorization: Bearer $ANTHROPIC_API_KEY" \
    -d '{
          "settings": {}
        }'
```

##### Response (200)

```json
{
  "id": "id",
  "created_at": "2019-12-27T18:11:19.117Z",
  "settings": {
    "enabled": true,
    "environment_id": "environment_id",
    "guest_policy": {
      "type": "allow"
    },
    "instructions": "instructions",
    "model": "model",
    "reply_mode": {
      "type": "automatic"
    }
  },
  "slack": {
    "channel_id": "C0456EFGH",
    "workspace_id": "T0123ABCD"
  },
  "sources": {
    "enabled": {
      "slack_channel_id": "slack_channel_id",
      "type": "slack_channel"
    },
    "environment_id": {
      "slack_channel_id": "slack_channel_id",
      "type": "slack_channel"
    },
    "guest_policy": {
      "slack_channel_id": "slack_channel_id",
      "type": "slack_channel"
    },
    "instructions": [
      {
        "slack_channel_id": "slack_channel_id",
        "type": "slack_channel"
      }
    ],
    "model": {
      "slack_channel_id": "slack_channel_id",
      "type": "slack_channel"
    },
    "reply_mode": {
      "slack_channel_id": "slack_channel_id",
      "type": "slack_channel"
    }
  },
  "type": "slack_channel",
  "updated_at": "2019-12-27T18:11:19.117Z"
}
```

### Remove Slack Channel

**DELETE** `/v1/organizations/claude_tag/slack_channels/{id}`

Remove a Slack channel from Claude Tag. This deletes the channel's stored settings and its Bundle Targets immediately. It then deletes, in the background, the channel's sessions and their transcripts, its memory, its routines and the artifacts published from it. None of it can be restored. The channel in Slack and its messages are unchanged.

While `enabled` resolves to `true` for the channel, as a read with `include_inherited=true` returns it, the request is refused with 400 and `error.details.error_code` `slack_channel_enabled`. Set `enabled` to `false` on the channel first. This check guards against removing a channel in use by mistake; it is not a way to keep Claude out. The removal deletes the channel's own `enabled: false` along with its other settings, so the channel inherits again, and Claude's next use of it can set it up anew with a new identifier.

The identifier returns 404 as soon as the request returns, so a repeated removal returns 404. A group direct message returns 400, and so does a channel that holds configuration this API does not manage.
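
Removing an enabled channel therefore takes two requests: turn it off, then delete it. A minimal sketch, assuming any 2xx status means success and that a 404 needs no further action; both function names and the messages are hypothetical.

```bash
# Hypothetical helper: send a request and print only its HTTP status.
request_status() {
  curl -sS -o /dev/null -w '%{http_code}' \
    -H 'anthropic-version: 2026-10-21' \
    -H 'anthropic-beta: experimental-claude-tag-2026-10-21' \
    -H "Authorization: Bearer $ANTHROPIC_API_KEY" \
    "$@"
}

# Hypothetical helper: disable the channel, then remove it. Removal cannot be undone.
remove_channel() {
  url="https://api.anthropic.com/v1/organizations/claude_tag/slack_channels/$1"

  # Step 1: store enabled=false so the removal is not refused with slack_channel_enabled.
  code=$(request_status -H 'Content-Type: application/json' \
    -d '{"settings": {"enabled": false}}' "$url")
  case $code in
    2??) ;;
    404) echo 'not found'; return 0 ;;
    *) echo "disable failed: HTTP $code" >&2; return 1 ;;
  esac

  # Step 2: delete. Assumption: any 2xx status means the removal succeeded.
  code=$(request_status -X DELETE "$url")
  case $code in
    2??) echo removed ;;
    404) echo 'not found' ;;
    *) echo "removal failed: HTTP $code" >&2; return 1 ;;
  esac
}
```

Treating 404 as a non-error makes `remove_channel "$ID"` safe to run twice, at the cost of also accepting a mistyped identifier.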

#### Path parameters

- `id: string`

  The channel's identifier, starting with `slch_`.

#### Headers

- `"anthropic-version": optional string`

  The version of the Claude API you want to use.

  Read more about versioning and our version history [here](https://platform.claude.com/docs/en/api/versioning?sdk=http).

- `"anthropic-beta": optional array of AnthropicBeta`

  This endpoint is in beta: requests must send `experimental-claude-tag-2026-10-21` in this header.

  - `string`

  - `"computer-use-2024-10-22"`

  - `"computer-use-2025-01-24"`

  - `"output-128k-2025-02-19"`

  - `"mcp-client-2025-04-04"`

  - `"mcp-client-2025-11-20"`

  - `"dev-full-thinking-2025-05-14"`

  - `"interleaved-thinking-2025-05-14"`

  - `"code-execution-2025-05-22"`

  - `"context-1m-2025-08-07"`

  - `"context-management-2025-06-27"`

  - `"model-context-window-exceeded-2025-08-26"`

  - `"fast-mode-2026-02-01"`

  - `"output-300k-2026-03-24"`

  - `"user-profiles-2026-03-24"`

  - `"user-profiles-2026-08-18"`

  - `"user-profiles-2026-09-04"`

  - `"advisor-tool-2026-03-01"`

  - `"managed-agents-2026-04-01"`

  - `"dreaming-2026-04-21"`

  - `"thinking-token-count-2026-05-13"`

  - `"server-side-fallback-2026-06-01"`

  - `"server-side-fallback-2026-07-01"`

  - `"fallback-credit-2026-06-01"`

  - `"fallback-credit-2026-07-01"`

  - `"agent-memory-2026-07-22"`

  - `"mid-conversation-tool-changes-2026-07-01"`

  - `"compact-2026-01-12"`

  - `"computer-use-2025-11-24"`

  - `"mcp-tunnels-2026-06-22"`

  - `"structured-outputs-2025-11-13"`

  - `"task-budgets-2026-03-13"`

  - `"thinking-display-updates-2026-08-18"`

  - `"mid-conversation-output-config-2026-07-01"`

  - `"thinking-binding-controls-2026-08-01"`

  - `"mid-conversation-system-clear-at-2026-08-21"`

  - `"compact-2026-09-04"`

  - `"inline-tools-2026-09-15"`

  - `"mcp-client-2026-09-15"`

  - `"ce-plugins-2026-09-01"`

  - `"spend-limit-reads-2026-09-26"`

  - `"telemetry-destinations-2026-08-11"`

  - `"webhooks-2026-10-07"`

  - `"admin-user-sign-out-2026-10-08"`

  - `"message-threads-2026-08-12"`

  - `"analytics-usage-cost-2026-08-24"`

  - `"experimental-claude-tag-2026-10-21"`

  - `"admin-ip-allowlist-2026-10-22"`

  - `"ce-claude-code-managed-settings-2026-10-06"`

  - `"ce-connectors-2026-09-16"`

  - `"ce-project-tags-2026-10-09"`

  - `"efs-2026-10-01"`

  - `"google-managed-data-controls-2026-09-01"`

  - `"mcp-client-2026-11-21"`

  - `"platform-efs-attestation-2026-11-05"`

  - `"resumption-2026-10-08"`

  - `"thinking-display-titles-2026-12-01"`

  - `"user-profiles-billing-2026-10-01"`

#### Returns

- `BetaClaudeTagDeletedSlackChannel object`

  Confirms that a Slack channel was removed from Claude Tag.

  - `type: "slack_channel_deleted"`

  - `slack_channel_id: string`

    The removed channel's identifier, starting with `slch_`.

  - `id: string`

    **Deprecated**: Use `slack_channel_id` instead. It always has the same value as `id`.

    The removed channel's identifier.

#### Errors

Any method can also return the general [HTTP errors](https://platform.claude.com/docs/en/api/errors?sdk=http).

Each code below is the value of `error.details.error_code` in the response body.

- `api_key_scope_missing` (HTTP status 403)

  The API key lacks the scope the request needs: `read:claude_tag` for a read, `write:claude_tag` for a change.

- `claude_tag_writes_not_enabled` (HTTP status 403)

  Changes through the Claude Tag API are not enabled for the organization.

- `compliance_configuration_restricted` (HTTP status 403)

  The organization's compliance configuration does not let Claude Tag store anything new.

- `organization_level_scoped_api_key_required` (HTTP status 403)

  The credential is not a scoped API key that is bound at the organization level.

- `slack_channel_set_up_settings_conflict` (HTTP status 409)

  The request set the channel up, and something else then changed or removed it. None of `settings` was stored.

#### Example

```bash
curl https://api.anthropic.com/v1/organizations/claude_tag/slack_channels/$ID \
    -X DELETE \
    -H 'anthropic-version: 2026-10-21' \
    -H 'anthropic-beta: experimental-claude-tag-2026-10-21' \
    -H "Authorization: Bearer $ANTHROPIC_API_KEY"
```

##### Response (200)

```json
{
  "id": "id",
  "slack_channel_id": "slack_channel_id",
  "type": "slack_channel_deleted"
}
```

## Claude Tag › Slack Workspaces

### List Slack Workspaces

**GET** `/v1/organizations/claude_tag/slack_workspaces`

List the Slack workspaces the organization owns that are set up, newest first by `created_at`.

Pass `slack_workspace_id` to look up one workspace by its Slack identifier: `data` then holds that workspace, or is empty when it is not set up. A workspace in a Slack Enterprise Grid the organization has connected returns 404 until it is set up.

With `include_inherited=true`, each workspace's `settings` holds what applies in it, and the request fails with 503 rather than resolve against a settings level that could not be read. A `page` cursor resumes only a request with the same `include_inherited` value.
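
One way to walk every page while keeping `include_inherited` fixed is sketched here. The function name `list_all_workspaces` is hypothetical, and reading `next_page` with `sed` assumes the cursor contains no double quotes; a JSON parser would be sturdier.

```bash
# Hypothetical helper: print the body of every page. $1 is true or false.
list_all_workspaces() {
  include_inherited="$1"
  page=""
  while :; do
    # Send the same include_inherited on every request so the cursor resumes.
    # The page parameter is added only once there is a cursor.
    body=$(curl -sS --fail -G \
      https://api.anthropic.com/v1/organizations/claude_tag/slack_workspaces \
      --data-urlencode "include_inherited=$include_inherited" \
      --data-urlencode "limit=100" \
      ${page:+--data-urlencode "page=$page"} \
      -H 'anthropic-version: 2026-10-21' \
      -H 'anthropic-beta: experimental-claude-tag-2026-10-21' \
      -H "Authorization: Bearer $ANTHROPIC_API_KEY") || return 1
    printf '%s\n' "$body"

    # Assumption: no quotes in the cursor. A null next_page yields "".
    page=$(printf '%s\n' "$body" | sed -n 's/.*"next_page": *"\([^"]*\)".*/\1/p')
    [ -n "$page" ] || break
  done
}
```

Call it as `list_all_workspaces true` to collect resolved settings for every workspace.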

#### Query parameters

- `include_inherited: optional boolean`

  When `true`, `settings` holds what applies in each workspace once the organization's Slack defaults are taken into account, and every member of `sources` names the level a value comes from. When `false` or left out, `settings` holds what each workspace itself stores.

- `limit: optional number`

  Number of items to return per page, between 1 and 100. Defaults to 20.

  format: int32, maximum: 100

- `page: optional string`

  Opaque cursor from a previous response's `next_page`.

- `slack_workspace_id: optional string`

  Slack's identifier for one workspace, as in the workspace object's `slack.workspace_id`, not its `id`. When set, `data` holds only that workspace, or is empty when the workspace is not set up.
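
A sketch of using `slack_workspace_id` to turn a Slack identifier into the `slws_` identifier the other endpoints take. The function name `find_workspace_id` is hypothetical, and extracting `id` with `sed` is a shortcut in place of a JSON parser.

```bash
# Hypothetical helper: print the slws_ id for a Slack workspace id such as T0123ABCD.
find_workspace_id() {
  # --fail makes curl exit non-zero on an HTTP error such as 404.
  body=$(curl -sS --fail -G \
    https://api.anthropic.com/v1/organizations/claude_tag/slack_workspaces \
    --data-urlencode "slack_workspace_id=$1" \
    -H 'anthropic-version: 2026-10-21' \
    -H 'anthropic-beta: experimental-claude-tag-2026-10-21' \
    -H "Authorization: Bearer $ANTHROPIC_API_KEY") || return 1

  # Prints nothing when data is empty.
  printf '%s\n' "$body" | sed -n 's/.*"id": *"\(slws_[^"]*\)".*/\1/p'
}
```

Empty output means the workspace is not set up; a non-zero exit covers HTTP errors, including the 404 for an Enterprise Grid workspace that is not yet set up.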

#### Headers

- `"anthropic-version": optional string`

  The version of the Claude API you want to use.

  Read more about versioning and our version history [here](https://platform.claude.com/docs/en/api/versioning?sdk=http).

- `"anthropic-beta": optional array of AnthropicBeta`

  This endpoint is in beta: requests must send `experimental-claude-tag-2026-10-21` in this header.

  - `string`

  - `"computer-use-2024-10-22"`

  - `"computer-use-2025-01-24"`

  - `"output-128k-2025-02-19"`

  - `"mcp-client-2025-04-04"`

  - `"mcp-client-2025-11-20"`

  - `"dev-full-thinking-2025-05-14"`

  - `"interleaved-thinking-2025-05-14"`

  - `"code-execution-2025-05-22"`

  - `"context-1m-2025-08-07"`

  - `"context-management-2025-06-27"`

  - `"model-context-window-exceeded-2025-08-26"`

  - `"fast-mode-2026-02-01"`

  - `"output-300k-2026-03-24"`

  - `"user-profiles-2026-03-24"`

  - `"user-profiles-2026-08-18"`

  - `"user-profiles-2026-09-04"`

  - `"advisor-tool-2026-03-01"`

  - `"managed-agents-2026-04-01"`

  - `"dreaming-2026-04-21"`

  - `"thinking-token-count-2026-05-13"`

  - `"server-side-fallback-2026-06-01"`

  - `"server-side-fallback-2026-07-01"`

  - `"fallback-credit-2026-06-01"`

  - `"fallback-credit-2026-07-01"`

  - `"agent-memory-2026-07-22"`

  - `"mid-conversation-tool-changes-2026-07-01"`

  - `"compact-2026-01-12"`

  - `"computer-use-2025-11-24"`

  - `"mcp-tunnels-2026-06-22"`

  - `"structured-outputs-2025-11-13"`

  - `"task-budgets-2026-03-13"`

  - `"thinking-display-updates-2026-08-18"`

  - `"mid-conversation-output-config-2026-07-01"`

  - `"thinking-binding-controls-2026-08-01"`

  - `"mid-conversation-system-clear-at-2026-08-21"`

  - `"compact-2026-09-04"`

  - `"inline-tools-2026-09-15"`

  - `"mcp-client-2026-09-15"`

  - `"ce-plugins-2026-09-01"`

  - `"spend-limit-reads-2026-09-26"`

  - `"telemetry-destinations-2026-08-11"`

  - `"webhooks-2026-10-07"`

  - `"admin-user-sign-out-2026-10-08"`

  - `"message-threads-2026-08-12"`

  - `"analytics-usage-cost-2026-08-24"`

  - `"experimental-claude-tag-2026-10-21"`

  - `"admin-ip-allowlist-2026-10-22"`

  - `"ce-claude-code-managed-settings-2026-10-06"`

  - `"ce-connectors-2026-09-16"`

  - `"ce-project-tags-2026-10-09"`

  - `"efs-2026-10-01"`

  - `"google-managed-data-controls-2026-09-01"`

  - `"mcp-client-2026-11-21"`

  - `"platform-efs-attestation-2026-11-05"`

  - `"resumption-2026-10-08"`

  - `"thinking-display-titles-2026-12-01"`

  - `"user-profiles-billing-2026-10-01"`

#### Returns

- `data: array of BetaClaudeTagSlackWorkspace`

  Workspaces on this page, newest first.

  - `type: "slack_workspace"`

  - `id: string`

    The workspace's identifier, starting with `slws_`. It does not change while the workspace stays set up. A workspace that is removed and set up again gets a new identifier, and the old one keeps returning 404; look the workspace up by its Slack identifier to find the new one.

  - `created_at: string`

    Time the workspace was set up, by whichever route. It stays the same as long as `id` does.

    format: date-time

  - `settings: BetaClaudeTagSettings`

    What the workspace itself stores or, with `include_inherited`, what applies in it. `sources` says which.

    - `enabled: boolean or null`

      Whether Claude is on. The nearest settings level that sets it decides.

    - `environment_id: string or null`

      The environment Claude's sessions run in, starting with `env_`, or the identifier of a self-hosted runner pool, starting with `ccpool_`. The nearest settings level that sets it decides.

    - `guest_policy: BetaClaudeTagGuestPolicy or null`

      What Claude does in a channel while a Slack guest is in it. The nearest settings level that sets it decides.

      - `BetaClaudeTagGuestPolicyAllow object`

        Claude answers in the channel.

        - `type: "allow"`

      - `BetaClaudeTagGuestPolicyRestrict object`

        Claude does not answer in the channel.

        - `type: "restrict"`

      - `BetaClaudeTagGuestPolicyChannelOnly object`

        Claude answers with only the Bundles attached to the channel itself.

        - `type: "channel_only"`

    - `instructions: string or null`

      Instructions for Claude. Instructions add up: the text from every settings level that sets them is joined, broadest first.

    - `model: string or null`

      The model Claude uses: a model identifier or the name of a model line. The nearest settings level that sets it decides. When none does, Claude uses the product's default model.

    - `reply_mode: BetaClaudeTagReplyMode or null`

      How Claude takes part in the channel. Only a channel stores a reply mode, and no settings level passes one on, so it is always null on a workspace. Null on a channel means the channel does not store one yet: Claude then follows the reply mode chosen in Slack, or `automatic` if none was chosen. A stored reply mode can be changed but never cleared.

      - `BetaClaudeTagReplyModeAutomatic object`

        Claude reads along and joins in when it can help, and pauses on its own in quiet or busy channels.

        - `type: "automatic"`

      - `BetaClaudeTagReplyModeMentionOnly object`

        Claude replies only when it is @-mentioned.

        - `type: "mention_only"`

      - `BetaClaudeTagReplyModeAlwaysAwake object`

        Like `automatic`, but Claude never pauses on its own. Available where it is enabled for the channel.

        - `type: "always_awake"`

      - `BetaClaudeTagReplyModeThread object`

        Every new top-level message in the channel gets its own reply from Claude, in a thread under it. Available where it is enabled for the channel, and only once Claude has been used in the channel.

        - `type: "thread"`

  - `slack: BetaClaudeTagSlackWorkspaceIdentifiers`

    Slack's own identifier for the workspace.

    - `workspace_id: string`

      Slack's identifier for the workspace, starting with `T`, such as `T0123ABCD`.

  - `sources: BetaClaudeTagSettingSources`

    For each setting, the settings level its value in `settings` comes from.

    - `enabled: BetaClaudeTagSettingSource or null`

      The settings level `enabled` comes from.

      - `BetaClaudeTagSlackChannelSettingSource object`

        The value comes from the addressed Slack channel itself.

        - `type: "slack_channel"`

        - `slack_channel_id: string`

          The channel's identifier, starting with `slch_`.

      - `BetaClaudeTagSlackWorkspaceSettingSource object`

        The value comes from a Slack workspace of the organization.

        - `type: "slack_workspace"`

        - `slack_workspace_id: string`

          The workspace's identifier, starting with `slws_`.

      - `BetaClaudeTagSlackParentChannelSettingSource object`

        The value comes from the channel that a code channel was started from. A parent channel contributes `instructions` and `environment_id` only.

        - `type: "slack_parent_channel"`

        - `slack_channel_id: string`

          The parent channel's identifier, starting with `slch_`.

      - `BetaClaudeTagSlackDefaultSettingSource object`

        The value comes from the organization's Slack defaults, which have no identifier.

        - `type: "slack_default"`

      - `BetaClaudeTagDefaultSettingSource object`

        No settings level sets a value, and the built-in default applies.

        - `type: "default"`

      - `BetaClaudeTagSlackGridChannelSettingSource object`

        The value comes from the addressed channel as it is set up under another workspace of its Enterprise Grid: a channel shared across the Grid keeps one Slack channel identifier in every workspace that sees it.

        - `type: "slack_grid_channel"`

        - `slack: BetaClaudeTagSlackChannelIdentifiers`

          Slack's own identifiers for the channel under that other workspace.

          - `channel_id: string`

            Slack's identifier for the channel, starting with `C` or `G`, such as `C0456EFGH`.

            minLength: 2, maxLength: 32

          - `workspace_id: string`

            Slack's identifier for the workspace the channel is in, starting with `T`, such as `T0123ABCD`.

            minLength: 2, maxLength: 32

    - `environment_id: BetaClaudeTagSettingSource or null`

      The settings level `environment_id` comes from.

    - `guest_policy: BetaClaudeTagSettingSource or null`

      The settings level `guest_policy` comes from.

    - `instructions: array of BetaClaudeTagSettingSource`

      Every settings level that contributes text to `instructions`, broadest first, in the order their text is joined. Empty when none does.

      - `BetaClaudeTagSlackChannelSettingSource object`

        The value comes from the addressed Slack channel itself.

      - `BetaClaudeTagSlackWorkspaceSettingSource object`

        The value comes from a Slack workspace of the organization.

      - `BetaClaudeTagSlackParentChannelSettingSource object`

        The value comes from the channel that a code channel was started from. A parent channel contributes `instructions` and `environment_id` only.

      - `BetaClaudeTagSlackDefaultSettingSource object`

        The value comes from the organization's Slack defaults, which have no identifier.

      - `BetaClaudeTagDefaultSettingSource object`

        No settings level sets a value, and the built-in default applies.

      - `BetaClaudeTagSlackGridChannelSettingSource object`

        The value comes from the addressed channel as it is set up under another workspace of its Enterprise Grid: a channel shared across the Grid keeps one Slack channel identifier in every workspace that sees it.

    - `model: BetaClaudeTagSettingSource or null`

      The settings level `model` comes from.

    - `reply_mode: BetaClaudeTagSettingSource or null`

      The settings level `reply_mode` comes from: the channel when it stores one. With `include_inherited=true` and no stored mode it is `default`.

  - `updated_at: string`

    Time Claude Tag's record of the workspace last changed. It advances on every change to a setting, and can also advance when something that no response includes changes. Treat a later value as a signal to read the workspace again, not as proof that a setting changed. Attaching or detaching a Bundle does not by itself advance it.

    format: date-time

- `next_page: string or null`

  Cursor for the next page. Null on the last page.
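
The fields above follow two inheritance rules: most settings take the value of the nearest level that sets one, while `instructions` accumulates. A rough offline model of both is sketched here. The function names and sample values are hypothetical, an empty string stands in for null, and the pieces of `instructions` are joined with a blank line between them.

```bash
# Hypothetical model of "the nearest settings level that sets it decides".
# Arguments run nearest first; an empty string stands in for null.
nearest_wins() {
  for value in "$@"; do
    if [ -n "$value" ]; then
      printf '%s\n' "$value"
      return 0
    fi
  done
  return 1  # No level sets a value.
}

# Hypothetical model of how instructions add up. Arguments run broadest first.
# The pieces are joined with a blank line between them.
join_instructions() {
  sep=''
  for text in "$@"; do
    if [ -n "$text" ]; then
      printf '%b%s\n' "$sep" "$text"
      sep='\n'
    fi
  done
}

# Workspace value first, then the organization's Slack default.
nearest_wins "" "env_shared"   # prints env_shared
nearest_wins "false" "true"    # prints false: an explicit false still counts as set

# Slack default first, then the workspace's own text.
join_instructions "Be concise." "Answer in French."
```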

#### Errors

Any method can also return the general [HTTP errors](https://platform.claude.com/docs/en/api/errors?sdk=http).

Each code below is the value of `error.details.error_code` in the response body.

- `api_key_scope_missing` (HTTP status 403)

  The API key lacks the scope the request needs: `read:claude_tag` for a read, `write:claude_tag` for a change.

- `claude_tag_writes_not_enabled` (HTTP status 403)

  Changes through the Claude Tag API are not enabled for the organization.

- `compliance_configuration_restricted` (HTTP status 403)

  The organization's compliance configuration does not let Claude Tag store anything new.

- `organization_level_scoped_api_key_required` (HTTP status 403)

  The credential is not a scoped API key that is bound at the organization level.
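
All four codes share HTTP status 403, so a client has to read `error.details.error_code` to tell them apart. A minimal sketch, where the function name `explain_403`, its messages and the trimmed sample body are hypothetical:

```bash
# Hypothetical helper: read an error body on stdin and print a short hint.
explain_403() {
  code=$(sed -n 's/.*"error_code": *"\([^"]*\)".*/\1/p')
  case "$code" in
    api_key_scope_missing)
      echo "key needs read:claude_tag or write:claude_tag" ;;
    claude_tag_writes_not_enabled)
      echo "changes are not enabled for the organization" ;;
    compliance_configuration_restricted)
      echo "compliance configuration blocks storing anything new" ;;
    organization_level_scoped_api_key_required)
      echo "use a scoped key bound at the organization level" ;;
    *)
      # Covers general HTTP errors and any code not listed here.
      echo "unrecognized error" ;;
  esac
}

# Hypothetical body, trimmed to the one field the helper reads.
echo '{"error": {"details": {"error_code": "api_key_scope_missing"}}}' | explain_403
```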

#### Example

```bash
curl https://api.anthropic.com/v1/organizations/claude_tag/slack_workspaces \
    -H 'anthropic-version: 2026-10-21' \
    -H 'anthropic-beta: experimental-claude-tag-2026-10-21' \
    -H "Authorization: Bearer $ANTHROPIC_API_KEY"
```

##### Response (200)

```json
{
  "data": [
    {
      "id": "id",
      "created_at": "2019-12-27T18:11:19.117Z",
      "settings": {
        "enabled": true,
        "environment_id": "environment_id",
        "guest_policy": {
          "type": "allow"
        },
        "instructions": "instructions",
        "model": "model",
        "reply_mode": {
          "type": "automatic"
        }
      },
      "slack": {
        "workspace_id": "workspace_id"
      },
      "sources": {
        "enabled": {
          "slack_channel_id": "slack_channel_id",
          "type": "slack_channel"
        },
        "environment_id": {
          "slack_channel_id": "slack_channel_id",
          "type": "slack_channel"
        },
        "guest_policy": {
          "slack_channel_id": "slack_channel_id",
          "type": "slack_channel"
        },
        "instructions": [
          {
            "slack_channel_id": "slack_channel_id",
            "type": "slack_channel"
          }
        ],
        "model": {
          "slack_channel_id": "slack_channel_id",
          "type": "slack_channel"
        },
        "reply_mode": {
          "slack_channel_id": "slack_channel_id",
          "type": "slack_channel"
        }
      },
      "type": "slack_workspace",
      "updated_at": "2019-12-27T18:11:19.117Z"
    }
  ],
  "next_page": "next_page"
}
```

### Get Slack Workspace

**GET** `/v1/organizations/claude_tag/slack_workspaces/{id}`

Get one Slack workspace and its settings. By default, `settings` holds what the workspace itself stores: a null setting is not set on the workspace and is inherited. With `include_inherited=true`, `settings` holds what applies in the workspace once the organization's Slack defaults are taken into account, and the request fails with 503 rather than resolve against a settings level that could not be read. Either way, `sources` names the settings level each value comes from.
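
A sketch of reading the resolved settings and retrying on 503. The function name `get_resolved_workspace` and the retry delays are hypothetical.

```bash
# Hypothetical helper: print the workspace with inherited settings applied.
get_resolved_workspace() {
  # Try up to three times with short waits.
  for delay in 0 1 2; do
    sleep "$delay"
    response=$(curl -sS -w '\n%{http_code}' \
      "https://api.anthropic.com/v1/organizations/claude_tag/slack_workspaces/$1?include_inherited=true" \
      -H 'anthropic-version: 2026-10-21' \
      -H 'anthropic-beta: experimental-claude-tag-2026-10-21' \
      -H "Authorization: Bearer $ANTHROPIC_API_KEY") || return 1
    http_status=$(printf '%s\n' "$response" | tail -n 1)

    if [ "$http_status" = 200 ]; then
      # Drop the trailing status line and print the body.
      printf '%s\n' "$response" | sed '$d'
      return 0
    fi
    # This sketch retries only on 503.
    [ "$http_status" = 503 ] || return 1
  done
  return 1
}
```

Falling back to a read without `include_inherited` would return only the stored values, which answers a different question, so the sketch fails instead.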

#### Path parameters

- `id: string`

  The workspace's identifier, starting with `slws_`.

#### Query parameters

- `include_inherited: optional boolean`

  When `true`, `settings` holds what applies in the workspace once the organization's Slack defaults are taken into account, and every member of `sources` names the level a value comes from. When `false` or left out, `settings` holds what the workspace itself stores.

#### Headers

- `"anthropic-version": optional string`

  The version of the Claude API you want to use.

  Read more about versioning and our version history [here](https://platform.claude.com/docs/en/api/versioning?sdk=http).

- `"anthropic-beta": optional array of AnthropicBeta`

  This endpoint is in beta: requests must send `experimental-claude-tag-2026-10-21` in this header.

  - `string`

  - `"computer-use-2024-10-22"`

  - `"computer-use-2025-01-24"`

  - `"output-128k-2025-02-19"`

  - `"mcp-client-2025-04-04"`

  - `"mcp-client-2025-11-20"`

  - `"dev-full-thinking-2025-05-14"`

  - `"interleaved-thinking-2025-05-14"`

  - `"code-execution-2025-05-22"`

  - `"context-1m-2025-08-07"`

  - `"context-management-2025-06-27"`

  - `"model-context-window-exceeded-2025-08-26"`

  - `"fast-mode-2026-02-01"`

  - `"output-300k-2026-03-24"`

  - `"user-profiles-2026-03-24"`

  - `"user-profiles-2026-08-18"`

  - `"user-profiles-2026-09-04"`

  - `"advisor-tool-2026-03-01"`

  - `"managed-agents-2026-04-01"`

  - `"dreaming-2026-04-21"`

  - `"thinking-token-count-2026-05-13"`

  - `"server-side-fallback-2026-06-01"`

  - `"server-side-fallback-2026-07-01"`

  - `"fallback-credit-2026-06-01"`

  - `"fallback-credit-2026-07-01"`

  - `"agent-memory-2026-07-22"`

  - `"mid-conversation-tool-changes-2026-07-01"`

  - `"compact-2026-01-12"`

  - `"computer-use-2025-11-24"`

  - `"mcp-tunnels-2026-06-22"`

  - `"structured-outputs-2025-11-13"`

  - `"task-budgets-2026-03-13"`

  - `"thinking-display-updates-2026-08-18"`

  - `"mid-conversation-output-config-2026-07-01"`

  - `"thinking-binding-controls-2026-08-01"`

  - `"mid-conversation-system-clear-at-2026-08-21"`

  - `"compact-2026-09-04"`

  - `"inline-tools-2026-09-15"`

  - `"mcp-client-2026-09-15"`

  - `"ce-plugins-2026-09-01"`

  - `"spend-limit-reads-2026-09-26"`

  - `"telemetry-destinations-2026-08-11"`

  - `"webhooks-2026-10-07"`

  - `"admin-user-sign-out-2026-10-08"`

  - `"message-threads-2026-08-12"`

  - `"analytics-usage-cost-2026-08-24"`

  - `"experimental-claude-tag-2026-10-21"`

  - `"admin-ip-allowlist-2026-10-22"`

  - `"ce-claude-code-managed-settings-2026-10-06"`

  - `"ce-connectors-2026-09-16"`

  - `"ce-project-tags-2026-10-09"`

  - `"efs-2026-10-01"`

  - `"google-managed-data-controls-2026-09-01"`

  - `"mcp-client-2026-11-21"`

  - `"platform-efs-attestation-2026-11-05"`

  - `"resumption-2026-10-08"`

  - `"thinking-display-titles-2026-12-01"`

  - `"user-profiles-billing-2026-10-01"`

#### Returns

- `BetaClaudeTagSlackWorkspace object`

  A Slack workspace the organization has connected, directly or through its Slack Enterprise Grid, with the settings it stores or, with `include_inherited`, the settings that apply in it.

  - `type: "slack_workspace"`

  - `id: string`

    The workspace's identifier, starting with `slws_`. It does not change while the workspace stays set up. A workspace that is removed and set up again gets a new identifier, and the old one keeps returning 404; look the workspace up by its Slack identifier to find the new one.

  - `created_at: string`

    Time the workspace was set up, by whichever route. It stays the same as long as `id` does.

    format: date-time

  - `settings: BetaClaudeTagSettings`

    What the workspace itself stores or, with `include_inherited`, what applies in it. `sources` says which.

    - `enabled: boolean or null`

      Whether Claude is on. The nearest settings level that sets it decides.

    - `environment_id: string or null`

      The environment Claude's sessions run in, starting with `env_`, or the identifier of a self-hosted runner pool, starting with `ccpool_`. The nearest settings level that sets it decides.

    - `guest_policy: BetaClaudeTagGuestPolicy or null`

      What Claude does in a channel while a Slack guest is in it. The nearest settings level that sets it decides.

      - `BetaClaudeTagGuestPolicyAllow object`

        Claude answers in the channel.

        - `type: "allow"`

      - `BetaClaudeTagGuestPolicyRestrict object`

        Claude does not answer in the channel.

        - `type: "restrict"`

      - `BetaClaudeTagGuestPolicyChannelOnly object`

        Claude answers with only the Bundles attached to the channel itself.

        - `type: "channel_only"`

    - `instructions: string or null`

      Instructions for Claude. Instructions add up: the text from every settings level that sets them is joined, broadest first.

    - `model: string or null`

      The model Claude uses: a model identifier or the name of a model line. The nearest settings level that sets it decides. When none does, Claude uses the product's default model.

    - `reply_mode: BetaClaudeTagReplyMode or null`

      How Claude takes part in the channel. Only a channel stores a reply mode, and no settings level passes one on, so it is always null on a workspace. Null on a channel means the channel does not store one yet: Claude then follows the reply mode chosen in Slack, or `automatic` if none was chosen. A stored reply mode can be changed but never cleared.

      - `BetaClaudeTagReplyModeAutomatic object`

        Claude reads along and joins in when it can help, and pauses on its own in quiet or busy channels.

        - `type: "automatic"`

      - `BetaClaudeTagReplyModeMentionOnly object`

        Claude replies only when it is @-mentioned.

        - `type: "mention_only"`

      - `BetaClaudeTagReplyModeAlwaysAwake object`

        Like `automatic`, but Claude never pauses on its own. Available where it is enabled for the channel.

        - `type: "always_awake"`

      - `BetaClaudeTagReplyModeThread object`

        Every new top-level message in the channel gets its own reply from Claude, in a thread under it. Available where it is enabled for the channel, and only once Claude has been used in the channel.

        - `type: "thread"`

  - `slack: BetaClaudeTagSlackWorkspaceIdentifiers`

    Slack's own identifier for the workspace.

    - `workspace_id: string`

      Slack's identifier for the workspace, starting with `T`, such as `T0123ABCD`.

  - `sources: BetaClaudeTagSettingSources`

    For each setting, the settings level its value in `settings` comes from.

    - `enabled: BetaClaudeTagSettingSource or null`

      The settings level `enabled` comes from.

      - `BetaClaudeTagSlackChannelSettingSource object`

        The value comes from the addressed Slack channel itself.

        - `type: "slack_channel"`

        - `slack_channel_id: string`

          The channel's identifier, starting with `slch_`.

      - `BetaClaudeTagSlackWorkspaceSettingSource object`

        The value comes from a Slack workspace of the organization.

        - `type: "slack_workspace"`

        - `slack_workspace_id: string`

          The workspace's identifier, starting with `slws_`.

      - `BetaClaudeTagSlackParentChannelSettingSource object`

        The value comes from the channel that a code channel was started from. A parent channel contributes `instructions` and `environment_id` only.

        - `type: "slack_parent_channel"`

        - `slack_channel_id: string`

          The parent channel's identifier, starting with `slch_`.

      - `BetaClaudeTagSlackDefaultSettingSource object`

        The value comes from the organization's Slack defaults, which have no identifier.

        - `type: "slack_default"`

      - `BetaClaudeTagDefaultSettingSource object`

        No settings level sets a value, and the built-in default applies.

        - `type: "default"`

      - `BetaClaudeTagSlackGridChannelSettingSource object`

        The value comes from the addressed channel as it is set up under another workspace of its Enterprise Grid: a channel shared across the Grid keeps one Slack channel identifier in every workspace that sees it.

        - `type: "slack_grid_channel"`

        - `slack: BetaClaudeTagSlackChannelIdentifiers`

          Slack's own identifiers for the channel under that other workspace.

          - `channel_id: string`

            Slack's identifier for the channel, starting with `C` or `G`, such as `C0456EFGH`.

            minLength: 2, maxLength: 32

          - `workspace_id: string`

            Slack's identifier for the workspace the channel is in, starting with `T`, such as `T0123ABCD`.

            minLength: 2, maxLength: 32

    - `environment_id: BetaClaudeTagSettingSource or null`

      The settings level `environment_id` comes from.

    - `guest_policy: BetaClaudeTagSettingSource or null`

      The settings level `guest_policy` comes from.

    - `instructions: array of BetaClaudeTagSettingSource`

      Every settings level that contributes text to `instructions`, broadest first, in the order their text is joined. Empty when none does.

      - `BetaClaudeTagSlackChannelSettingSource object`

        The value comes from the addressed Slack channel itself.

      - `BetaClaudeTagSlackWorkspaceSettingSource object`

        The value comes from a Slack workspace of the organization.

      - `BetaClaudeTagSlackParentChannelSettingSource object`

        The value comes from the channel that a code channel was started from. A parent channel contributes `instructions` and `environment_id` only.

      - `BetaClaudeTagSlackDefaultSettingSource object`

        The value comes from the organization's Slack defaults, which have no identifier.

      - `BetaClaudeTagDefaultSettingSource object`

        No settings level sets a value, and the built-in default applies.

      - `BetaClaudeTagSlackGridChannelSettingSource object`

        The value comes from the addressed channel as it is set up under another workspace of its Enterprise Grid: a channel shared across the Grid keeps one Slack channel identifier in every workspace that sees it.

    - `model: BetaClaudeTagSettingSource or null`

      The settings level `model` comes from.

    - `reply_mode: BetaClaudeTagSettingSource or null`

      The settings level `reply_mode` comes from: the channel when it stores one. With `include_inherited=true` and no stored mode it is `default`.

  - `updated_at: string`

    Time Claude Tag's record of the workspace last changed. It advances on every change to a setting, and can also advance when something that no response includes changes. Treat a later value as a signal to read the workspace again, not as proof that a setting changed. Attaching or detaching a Bundle does not by itself advance it.

    format: date-time

#### Errors

Any method can also return the general [HTTP errors](https://platform.claude.com/docs/en/api/errors?sdk=http).

Each code below is the value of `error.details.error_code` in the response body.

- `api_key_scope_missing` (HTTP status 403)

  The API key lacks the scope the request needs: `read:claude_tag` for a read, `write:claude_tag` for a change.

- `claude_tag_writes_not_enabled` (HTTP status 403)

  Changes through the Claude Tag API are not enabled for the organization.

- `compliance_configuration_restricted` (HTTP status 403)

  The organization's compliance configuration does not let Claude Tag store anything new.

- `organization_level_scoped_api_key_required` (HTTP status 403)

  The credential is not a scoped API key that is bound at the organization level.

#### Example

```bash
curl https://api.anthropic.com/v1/organizations/claude_tag/slack_workspaces/$ID \
    -H 'anthropic-version: 2026-10-21' \
    -H 'anthropic-beta: experimental-claude-tag-2026-10-21' \
    -H "Authorization: Bearer $ANTHROPIC_API_KEY"
```

##### Response (200)

```json
{
  "id": "id",
  "created_at": "2019-12-27T18:11:19.117Z",
  "settings": {
    "enabled": true,
    "environment_id": "environment_id",
    "guest_policy": {
      "type": "allow"
    },
    "instructions": "instructions",
    "model": "model",
    "reply_mode": {
      "type": "automatic"
    }
  },
  "slack": {
    "workspace_id": "workspace_id"
  },
  "sources": {
    "enabled": {
      "slack_channel_id": "slack_channel_id",
      "type": "slack_channel"
    },
    "environment_id": {
      "slack_channel_id": "slack_channel_id",
      "type": "slack_channel"
    },
    "guest_policy": {
      "slack_channel_id": "slack_channel_id",
      "type": "slack_channel"
    },
    "instructions": [
      {
        "slack_channel_id": "slack_channel_id",
        "type": "slack_channel"
      }
    ],
    "model": {
      "slack_channel_id": "slack_channel_id",
      "type": "slack_channel"
    },
    "reply_mode": {
      "slack_channel_id": "slack_channel_id",
      "type": "slack_channel"
    }
  },
  "type": "slack_workspace",
  "updated_at": "2019-12-27T18:11:19.117Z"
}
```
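
Because `updated_at` signals that the workspace should be read again, a client can use it to decide when a cached copy is stale. This is a minimal sketch, assuming the caller has observed an `updated_at` value in some other response. The names `updated_at` and `refresh_workspace` and the cache file are hypothetical, and any differing timestamp is treated as stale.

```bash
# Hypothetical helper: print the first updated_at value from JSON on stdin.
updated_at() {
  sed -n 's/.*"updated_at"[[:space:]]*:[[:space:]]*"\([^"]*\)".*/\1/p' | head -n 1
}

# Hypothetical helper: refresh_workspace ID OBSERVED_UPDATED_AT CACHE_FILE
# Assumption: any timestamp that differs from the cached one means "stale".
refresh_workspace() {
  local id="$1" observed="$2" cache="$3"
  if [ -f "$cache" ] && [ "$(updated_at < "$cache")" = "$observed" ]; then
    echo "cache is current"
    return 0
  fi
  # Write to a temporary file so a failed request keeps the old cache intact.
  curl -sS --fail "https://api.anthropic.com/v1/organizations/claude_tag/slack_workspaces/$id" \
      -H 'anthropic-version: 2026-10-21' \
      -H 'anthropic-beta: experimental-claude-tag-2026-10-21' \
      -H "Authorization: Bearer $ANTHROPIC_API_KEY" > "$cache.tmp" || return 1
  mv "$cache.tmp" "$cache"
  echo "re-read"
}
```

A re-read does not prove that a setting changed; compare `settings` in the old and new copies to find out.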

### Update Slack Workspace

**POST** `/v1/organizations/claude_tag/slack_workspaces/{id}`

Change the settings a Slack workspace stores. The update is partial: a setting left out is unchanged, and a setting sent as null is cleared, so the workspace inherits it. If any value is refused, no setting in the request is stored.
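
A single request can set one setting, clear another, and leave the rest alone. The following is a minimal sketch; `update_workspace` is a hypothetical helper name, and it assumes its second argument is already a valid JSON object.

```bash
# Hypothetical helper: update_workspace ID SETTINGS_JSON
# Assumption: SETTINGS_JSON is a valid JSON object; it is not validated here.
update_workspace() {
  local id="$1" settings="$2"
  curl -sS "https://api.anthropic.com/v1/organizations/claude_tag/slack_workspaces/$id" \
      -H 'Content-Type: application/json' \
      -H 'anthropic-version: 2026-10-21' \
      -H 'anthropic-beta: experimental-claude-tag-2026-10-21' \
      -H "Authorization: Bearer $ANTHROPIC_API_KEY" \
      -d "{\"settings\": $settings}"
}

# Set guest_policy, clear model so the workspace inherits it, and leave
# enabled, environment_id, and instructions unchanged by omitting them:
# update_workspace "$ID" '{"guest_policy": {"type": "channel_only"}, "model": null}'
```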

#### Path parameters

- `id: string`

  The workspace's identifier, starting with `slws_`.

#### Headers

- `"anthropic-version": optional string`

  The version of the Claude API you want to use.

  Read more about versioning and our version history [here](https://platform.claude.com/docs/en/api/versioning?sdk=http).

- `"anthropic-beta": optional array of AnthropicBeta`

  This endpoint is in beta: requests must send `experimental-claude-tag-2026-10-21` in this header.

  - `string`

  - `"computer-use-2024-10-22"`

  - `"computer-use-2025-01-24"`

  - `"output-128k-2025-02-19"`

  - `"mcp-client-2025-04-04"`

  - `"mcp-client-2025-11-20"`

  - `"dev-full-thinking-2025-05-14"`

  - `"interleaved-thinking-2025-05-14"`

  - `"code-execution-2025-05-22"`

  - `"context-1m-2025-08-07"`

  - `"context-management-2025-06-27"`

  - `"model-context-window-exceeded-2025-08-26"`

  - `"fast-mode-2026-02-01"`

  - `"output-300k-2026-03-24"`

  - `"user-profiles-2026-03-24"`

  - `"user-profiles-2026-08-18"`

  - `"user-profiles-2026-09-04"`

  - `"advisor-tool-2026-03-01"`

  - `"managed-agents-2026-04-01"`

  - `"dreaming-2026-04-21"`

  - `"thinking-token-count-2026-05-13"`

  - `"server-side-fallback-2026-06-01"`

  - `"server-side-fallback-2026-07-01"`

  - `"fallback-credit-2026-06-01"`

  - `"fallback-credit-2026-07-01"`

  - `"agent-memory-2026-07-22"`

  - `"mid-conversation-tool-changes-2026-07-01"`

  - `"compact-2026-01-12"`

  - `"computer-use-2025-11-24"`

  - `"mcp-tunnels-2026-06-22"`

  - `"structured-outputs-2025-11-13"`

  - `"task-budgets-2026-03-13"`

  - `"thinking-display-updates-2026-08-18"`

  - `"mid-conversation-output-config-2026-07-01"`

  - `"thinking-binding-controls-2026-08-01"`

  - `"mid-conversation-system-clear-at-2026-08-21"`

  - `"compact-2026-09-04"`

  - `"inline-tools-2026-09-15"`

  - `"mcp-client-2026-09-15"`

  - `"ce-plugins-2026-09-01"`

  - `"spend-limit-reads-2026-09-26"`

  - `"telemetry-destinations-2026-08-11"`

  - `"webhooks-2026-10-07"`

  - `"admin-user-sign-out-2026-10-08"`

  - `"message-threads-2026-08-12"`

  - `"analytics-usage-cost-2026-08-24"`

  - `"experimental-claude-tag-2026-10-21"`

  - `"admin-ip-allowlist-2026-10-22"`

  - `"ce-claude-code-managed-settings-2026-10-06"`

  - `"ce-connectors-2026-09-16"`

  - `"ce-project-tags-2026-10-09"`

  - `"efs-2026-10-01"`

  - `"google-managed-data-controls-2026-09-01"`

  - `"mcp-client-2026-11-21"`

  - `"platform-efs-attestation-2026-11-05"`

  - `"resumption-2026-10-08"`

  - `"thinking-display-titles-2026-12-01"`

  - `"user-profiles-billing-2026-10-01"`

#### Body parameters

- `settings: BetaClaudeTagSettingsUpdate`

  The settings to change.

  - `enabled: optional boolean or null`

    Whether Claude is on. `true` on a channel turns Claude on in it even when its workspace stores `false`. Null clears it.

  - `environment_id: optional string or null`

    The environment Claude's sessions run in. Either the identifier of one of the organization's active environments (starting with `env_`) or the identifier of one of its self-hosted runner pools that every member may use (starting with `ccpool_`). Null clears it.

    minLength: 1, maxLength: 64

  - `guest_policy: optional BetaClaudeTagGuestPolicy or null`

    What Claude does in a channel while a Slack guest is in it. Null clears it.

    - `BetaClaudeTagGuestPolicyAllow object`

      Claude answers in the channel.

      - `type: "allow"`

    - `BetaClaudeTagGuestPolicyRestrict object`

      Claude does not answer in the channel.

      - `type: "restrict"`

    - `BetaClaudeTagGuestPolicyChannelOnly object`

      Claude answers with only the Bundles attached to the channel itself.

      - `type: "channel_only"`

  - `instructions: optional string or null`

    Instructions for Claude, up to 8,192 characters after leading and trailing white space is trimmed. Null or blank text clears them.

  - `model: optional string or null`

    The model Claude uses: the identifier of a model, or the name of a model line, that the organization is entitled to for Claude Tag. Null clears it.

    minLength: 1, maxLength: 128

  - `reply_mode: optional BetaClaudeTagReplyMode or null`

    How Claude takes part in the channel: `automatic`, `mention_only`, `always_awake`, or `thread`. Only a channel accepts a reply mode: a workspace update that sends a value is refused, and one that sends null changes nothing. A stored reply mode can be changed but never cleared, so null changes nothing on a channel that stores none and is refused on a channel that stores one. To get Claude's default behavior, send `automatic`.

    - `BetaClaudeTagReplyModeAutomatic object`

      Claude reads along and joins in when it can help, and pauses on its own in quiet or busy channels.

      - `type: "automatic"`

    - `BetaClaudeTagReplyModeMentionOnly object`

      Claude replies only when it is @-mentioned.

      - `type: "mention_only"`

    - `BetaClaudeTagReplyModeAlwaysAwake object`

      Like `automatic`, but Claude never pauses on its own. Available where it is enabled for the channel.

      - `type: "always_awake"`

    - `BetaClaudeTagReplyModeThread object`

      Every new top-level message in the channel gets its own reply from Claude, in a thread under it. Available where it is enabled for the channel, and only once Claude has been used in the channel.

      - `type: "thread"`
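
Since one refused value means nothing in the request is stored, it can help to check the documented limits before sending. This is a minimal sketch with hypothetical helper names. It checks format only (the server still decides whether an environment exists or a mode is enabled), and it assumes a UTF-8 locale so that `wc -m` counts characters.

```bash
# Hypothetical helper: succeed if the value has a known prefix and fits maxLength 64.
check_environment_id() {
  case "$1" in
    env_* | ccpool_*) [ "${#1}" -le 64 ] ;;
    *) return 1 ;;
  esac
}

# Hypothetical helper: succeed if the trimmed text is at most 8,192 characters.
# Assumption: a UTF-8 locale, so wc -m counts characters rather than bytes.
check_instructions() {
  local text="$1"
  text="${text#"${text%%[![:space:]]*}"}"   # drop leading white space
  text="${text%"${text##*[![:space:]]}"}"   # drop trailing white space
  [ "$(printf '%s' "$text" | wc -m)" -le 8192 ]
}

# Hypothetical helper: reply_mode_outcome TARGET STORED SENT
# TARGET is workspace or channel; STORED is the current mode or "none".
reply_mode_outcome() {
  case "$1:$3" in
    workspace:null) echo "unchanged" ;;
    workspace:*) echo "refused" ;;
    channel:null)
      if [ "$2" = "none" ]; then echo "unchanged"; else echo "refused"; fi ;;
    channel:*) echo "allowed" ;;   # some modes must also be enabled for the channel
  esac
}

reply_mode_outcome workspace none automatic   # prints "refused"
reply_mode_outcome channel thread null        # prints "refused"
```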

#### Returns

- `BetaClaudeTagSlackWorkspace object`

  A Slack workspace the organization has connected, either directly or through its Slack Enterprise Grid. It includes the settings the workspace stores or, with `include_inherited`, the settings that apply in it.

  - `type: "slack_workspace"`

  - `id: string`

    The workspace's identifier. Starts with `slws_`. It does not change while the workspace remains set up. A workspace that is removed and set up again gets a new identifier, and the old one keeps returning 404. To find the new identifier, look the workspace up by its Slack identifier.

  - `created_at: string`

    Time the workspace was set up, by whichever route. It stays the same for as long as `id` does.

    format: date-time

  - `settings: BetaClaudeTagSettings`

    What the workspace itself stores or, with `include_inherited`, what applies in it. `sources` says which.

    - `enabled: boolean or null`

      Whether Claude is on. The nearest settings level that sets it decides.

    - `environment_id: string or null`

      The environment Claude's sessions run in, starting with `env_`, or the identifier of a self-hosted runner pool, starting with `ccpool_`. The nearest settings level that sets it decides.

    - `guest_policy: BetaClaudeTagGuestPolicy or null`

      What Claude does in a channel while a Slack guest is in it. The nearest settings level that sets it decides.

      - `BetaClaudeTagGuestPolicyAllow object`

        Claude answers in the channel.

        - `type: "allow"`

      - `BetaClaudeTagGuestPolicyRestrict object`

        Claude does not answer in the channel.

        - `type: "restrict"`

      - `BetaClaudeTagGuestPolicyChannelOnly object`

        Claude answers with only the Bundles attached to the channel itself.

        - `type: "channel_only"`

    - `instructions: string or null`

      Instructions for Claude. Instructions add up: the text of every settings level that sets it is joined, broadest first.

    - `model: string or null`

      The model Claude uses: a model identifier or the name of a model line. The nearest settings level that sets it decides. When none does, Claude uses the product's default model.

    - `reply_mode: BetaClaudeTagReplyMode or null`

      How Claude takes part in the channel. Only a channel stores a reply mode, and it is never inherited from another settings level, so it is always null on a workspace. Null on a channel means the channel stores none yet: Claude then follows the reply mode chosen in Slack or, if none was chosen, `automatic`. A stored reply mode can be changed but never cleared.

      - `BetaClaudeTagReplyModeAutomatic object`

        Claude reads along and joins in when it can help, and pauses on its own in quiet or busy channels.

        - `type: "automatic"`

      - `BetaClaudeTagReplyModeMentionOnly object`

        Claude replies only when it is @-mentioned.

        - `type: "mention_only"`

      - `BetaClaudeTagReplyModeAlwaysAwake object`

        Like `automatic`, but Claude never pauses on its own. Available where it is enabled for the channel.

        - `type: "always_awake"`

      - `BetaClaudeTagReplyModeThread object`

        Every new top-level message in the channel gets its own reply from Claude, in a thread under it. Available where it is enabled for the channel, and only once Claude has been used in the channel.

        - `type: "thread"`

  - `slack: BetaClaudeTagSlackWorkspaceIdentifiers`

    Slack's own identifier for the workspace.

    - `workspace_id: string`

      Slack's identifier for the workspace, starting with `T`, such as `T0123ABCD`.

  - `sources: BetaClaudeTagSettingSources`

    For each setting, the settings level its value in `settings` comes from.

    - `enabled: BetaClaudeTagSettingSource or null`

      The settings level `enabled` comes from.

      - `BetaClaudeTagSlackChannelSettingSource object`

        The value comes from the addressed Slack channel itself.

        - `type: "slack_channel"`

        - `slack_channel_id: string`

          The channel's identifier, starting with `slch_`.

      - `BetaClaudeTagSlackWorkspaceSettingSource object`

        The value comes from a Slack workspace of the organization.

        - `type: "slack_workspace"`

        - `slack_workspace_id: string`

          The workspace's identifier, starting with `slws_`.

      - `BetaClaudeTagSlackParentChannelSettingSource object`

        The value comes from the channel that a code channel was started from. A parent channel contributes `instructions` and `environment_id` only.

        - `type: "slack_parent_channel"`

        - `slack_channel_id: string`

          The parent channel's identifier, starting with `slch_`.

      - `BetaClaudeTagSlackDefaultSettingSource object`

        The value comes from the organization's Slack defaults, which have no identifier.

        - `type: "slack_default"`

      - `BetaClaudeTagDefaultSettingSource object`

        No settings level sets a value, and the built-in default applies.

        - `type: "default"`

      - `BetaClaudeTagSlackGridChannelSettingSource object`

        The value comes from the addressed channel as it is set up under another workspace of its Enterprise Grid: a channel shared across the Grid keeps one Slack channel identifier in every workspace that sees it.

        - `type: "slack_grid_channel"`

        - `slack: BetaClaudeTagSlackChannelIdentifiers`

          Slack's own identifiers for the channel under that other workspace.

          - `channel_id: string`

            Slack's identifier for the channel, starting with `C` or `G`, such as `C0456EFGH`.

            minLength: 2, maxLength: 32

          - `workspace_id: string`

            Slack's identifier for the workspace the channel is in, starting with `T`, such as `T0123ABCD`.

            minLength: 2, maxLength: 32

    - `environment_id: BetaClaudeTagSettingSource or null`

      The settings level `environment_id` comes from.

    - `guest_policy: BetaClaudeTagSettingSource or null`

      The settings level `guest_policy` comes from.

    - `instructions: array of BetaClaudeTagSettingSource`

      Every settings level that contributes text to `instructions`, broadest first, in the order their text is joined. Empty when none does.

      - `BetaClaudeTagSlackChannelSettingSource object`

        The value comes from the addressed Slack channel itself.

      - `BetaClaudeTagSlackWorkspaceSettingSource object`

        The value comes from a Slack workspace of the organization.

      - `BetaClaudeTagSlackParentChannelSettingSource object`

        The value comes from the channel that a code channel was started from. A parent channel contributes `instructions` and `environment_id` only.

      - `BetaClaudeTagSlackDefaultSettingSource object`

        The value comes from the organization's Slack defaults, which have no identifier.

      - `BetaClaudeTagDefaultSettingSource object`

        No settings level sets a value, and the built-in default applies.

      - `BetaClaudeTagSlackGridChannelSettingSource object`

        The value comes from the addressed channel as it is set up under another workspace of its Enterprise Grid: a channel shared across the Grid keeps one Slack channel identifier in every workspace that sees it.

    - `model: BetaClaudeTagSettingSource or null`

      The settings level `model` comes from.

    - `reply_mode: BetaClaudeTagSettingSource or null`

      The settings level `reply_mode` comes from: the channel, when it stores one. With `include_inherited=true` and no stored mode, it is `default`.

  - `updated_at: string`

    Time Claude Tag's record of the workspace last changed. It advances on every change to a setting, and it can also advance when data that no response includes changes. A later value therefore means the workspace should be read again, not necessarily that a setting changed. Attaching or detaching a Bundle does not by itself advance it.

    format: date-time
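
The two resolution rules above (the nearest level wins for most settings, while `instructions` add up) can be modeled locally. This is an illustrative sketch, not the service's implementation. The levels run broadest first (Slack defaults, workspace, channel), and `instructions` are joined with a blank line between. The helper names are hypothetical, and the empty string for "unset" is an assumption.

```bash
# Arguments are ordered broadest first. Assumption: "" means the level is unset.

# Hypothetical helper: print the value from the nearest level that sets one.
nearest_value() {
  local result="" value
  for value in "$@"; do
    if [ -n "$value" ]; then result="$value"; fi
  done
  printf '%s\n' "$result"
}

# Hypothetical helper: print the text of every level that sets it, broadest first.
# A blank line separates the parts.
joined_instructions() {
  local value sep=""
  for value in "$@"; do
    if [ -n "$value" ]; then printf '%s%s\n' "$sep" "$value"; sep=$'\n'; fi
  done
}

# enabled: unset in Slack defaults, false on the workspace, true on the channel.
nearest_value "" false true   # prints "true"
joined_instructions "Be polite." "" "Keep replies short."
```

To see the values the service actually resolves, read them with `include_inherited` and check `sources`.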

#### Errors

Any method can also return the general [HTTP errors](https://platform.claude.com/docs/en/api/errors?sdk=http).

Each code below is the value of `error.details.error_code` in the response body.

- `api_key_scope_missing` (HTTP status 403)

  The API key lacks the scope the request needs: `read:claude_tag` for a read, `write:claude_tag` for a change.

- `claude_tag_writes_not_enabled` (HTTP status 403)

  Changes through the Claude Tag API are not enabled for the organization.

- `compliance_configuration_restricted` (HTTP status 403)

  The organization's compliance configuration does not let Claude Tag store anything new.

- `organization_level_scoped_api_key_required` (HTTP status 403)

  The credential is not a scoped API key that is bound at the organization level.

- `environment_not_found` (HTTP status 404)

  `settings.environment_id` names no Environment within the organization's reach.

- `slack_channel_set_up_environment_not_found` (HTTP status 404)

  `settings.environment_id` names no Environment within the organization's reach, and the request had already set the channel up when the error occurred. The channel stays set up with every setting unset.

- `slack_channel_set_up_settings_conflict` (HTTP status 409)

  The request set the channel up, and then something else changed or removed the channel. None of the values in `settings` were stored.

#### Example

```bash
curl https://api.anthropic.com/v1/organizations/claude_tag/slack_workspaces/$ID \
    -H 'Content-Type: application/json' \
    -H 'anthropic-version: 2026-10-21' \
    -H 'anthropic-beta: experimental-claude-tag-2026-10-21' \
    -H "Authorization: Bearer $ANTHROPIC_API_KEY" \
    -d '{
          "settings": {
            "enabled": true,
            "instructions": "Keep replies short."
          }
        }'
```

##### Response (200)

```json
{
  "id": "id",
  "created_at": "2019-12-27T18:11:19.117Z",
  "settings": {
    "enabled": true,
    "environment_id": "environment_id",
    "guest_policy": {
      "type": "allow"
    },
    "instructions": "instructions",
    "model": "model",
    "reply_mode": {
      "type": "automatic"
    }
  },
  "slack": {
    "workspace_id": "workspace_id"
  },
  "sources": {
    "enabled": {
      "slack_channel_id": "slack_channel_id",
      "type": "slack_channel"
    },
    "environment_id": {
      "slack_channel_id": "slack_channel_id",
      "type": "slack_channel"
    },
    "guest_policy": {
      "slack_channel_id": "slack_channel_id",
      "type": "slack_channel"
    },
    "instructions": [
      {
        "slack_channel_id": "slack_channel_id",
        "type": "slack_channel"
      }
    ],
    "model": {
      "slack_channel_id": "slack_channel_id",
      "type": "slack_channel"
    },
    "reply_mode": {
      "slack_channel_id": "slack_channel_id",
      "type": "slack_channel"
    }
  },
  "type": "slack_workspace",
  "updated_at": "2019-12-27T18:11:19.117Z"
}
```

## Claude Tag › Bundles

### List Bundles

**GET** `/v1/organizations/claude_tag/bundles`

List the organization's Bundles, newest first by `created_at`. A Bundle that Claude Tag manages for itself is not listed.

#### Query parameters

- `limit: optional number`

  Number of items to return per page, between 1 and 100. Defaults to 20.

  format: int32, maximum: 100

- `page: optional string`

  Opaque cursor from a previous response's `next_page`.
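
To read every Bundle, pass each response's `next_page` back as `page` until it is null. The following is a minimal sketch; `list_bundle_ids` is a hypothetical helper name, and the text extraction assumes the cursor contains no escaped quotes.

```bash
# Hypothetical helper: print the identifier of every Bundle, one per line.
list_bundle_ids() {
  local page="" body
  while :; do
    # -G sends the data as a query string; page is added only when non-empty.
    body=$(curl -sS --fail -G https://api.anthropic.com/v1/organizations/claude_tag/bundles \
        --data-urlencode 'limit=100' \
        ${page:+--data-urlencode "page=$page"} \
        -H 'anthropic-version: 2026-10-21' \
        -H 'anthropic-beta: experimental-claude-tag-2026-10-21' \
        -H "Authorization: Bearer $ANTHROPIC_API_KEY") || return 1
    printf '%s\n' "$body" | grep -o '"id"[[:space:]]*:[[:space:]]*"capp_[^"]*"' | cut -d '"' -f 4
    # Assumption: the cursor has no escaped quotes. A null next_page yields "".
    page=$(printf '%s\n' "$body" | sed -n 's/.*"next_page"[[:space:]]*:[[:space:]]*"\([^"]*\)".*/\1/p')
    [ -n "$page" ] || break
  done
}
```

The cursor is opaque, so the sketch URL-encodes it and passes it back unchanged.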

#### Headers

- `"anthropic-version": optional string`

  The version of the Claude API you want to use.

  Read more about versioning and our version history [here](https://platform.claude.com/docs/en/api/versioning?sdk=http).

- `"anthropic-beta": optional array of AnthropicBeta`

  This endpoint is in beta: requests must send `experimental-claude-tag-2026-10-21` in this header.

  - `string`

  - `"computer-use-2024-10-22"`

  - `"computer-use-2025-01-24"`

  - `"output-128k-2025-02-19"`

  - `"mcp-client-2025-04-04"`

  - `"mcp-client-2025-11-20"`

  - `"dev-full-thinking-2025-05-14"`

  - `"interleaved-thinking-2025-05-14"`

  - `"code-execution-2025-05-22"`

  - `"context-1m-2025-08-07"`

  - `"context-management-2025-06-27"`

  - `"model-context-window-exceeded-2025-08-26"`

  - `"fast-mode-2026-02-01"`

  - `"output-300k-2026-03-24"`

  - `"user-profiles-2026-03-24"`

  - `"user-profiles-2026-08-18"`

  - `"user-profiles-2026-09-04"`

  - `"advisor-tool-2026-03-01"`

  - `"managed-agents-2026-04-01"`

  - `"dreaming-2026-04-21"`

  - `"thinking-token-count-2026-05-13"`

  - `"server-side-fallback-2026-06-01"`

  - `"server-side-fallback-2026-07-01"`

  - `"fallback-credit-2026-06-01"`

  - `"fallback-credit-2026-07-01"`

  - `"agent-memory-2026-07-22"`

  - `"mid-conversation-tool-changes-2026-07-01"`

  - `"compact-2026-01-12"`

  - `"computer-use-2025-11-24"`

  - `"mcp-tunnels-2026-06-22"`

  - `"structured-outputs-2025-11-13"`

  - `"task-budgets-2026-03-13"`

  - `"thinking-display-updates-2026-08-18"`

  - `"mid-conversation-output-config-2026-07-01"`

  - `"thinking-binding-controls-2026-08-01"`

  - `"mid-conversation-system-clear-at-2026-08-21"`

  - `"compact-2026-09-04"`

  - `"inline-tools-2026-09-15"`

  - `"mcp-client-2026-09-15"`

  - `"ce-plugins-2026-09-01"`

  - `"spend-limit-reads-2026-09-26"`

  - `"telemetry-destinations-2026-08-11"`

  - `"webhooks-2026-10-07"`

  - `"admin-user-sign-out-2026-10-08"`

  - `"message-threads-2026-08-12"`

  - `"analytics-usage-cost-2026-08-24"`

  - `"experimental-claude-tag-2026-10-21"`

  - `"admin-ip-allowlist-2026-10-22"`

  - `"ce-claude-code-managed-settings-2026-10-06"`

  - `"ce-connectors-2026-09-16"`

  - `"ce-project-tags-2026-10-09"`

  - `"efs-2026-10-01"`

  - `"google-managed-data-controls-2026-09-01"`

  - `"mcp-client-2026-11-21"`

  - `"platform-efs-attestation-2026-11-05"`

  - `"resumption-2026-10-08"`

  - `"thinking-display-titles-2026-12-01"`

  - `"user-profiles-billing-2026-10-01"`

#### Returns

- `data: array of BetaClaudeTagBundle`

  Bundles on this page, newest first.

  - `type: "bundle"`

  - `id: string`

    The Bundle's identifier. Starts with `capp_`.

  - `created_at: string`

    Time the Bundle was created.

    format: date-time

  - `description: string or null`

    What the Bundle is for. Null when it has none.

  - `display_name: string`

    The Bundle's name. Always set.

  - `instructions: string or null`

    Instructions for Claude, added to the instructions of every session that can use the Bundle. Null when it has none.

  - `updated_at: string`

    Time of the last change to the Bundle.

    format: date-time

- `next_page: string or null`

  Cursor for the next page. Null on the last page.

#### Errors

Any method can also return the general [HTTP errors](https://platform.claude.com/docs/en/api/errors?sdk=http).

Each code below is the value of `error.details.error_code` in the response body.

- `api_key_scope_missing` (HTTP status 403)

  The API key lacks the scope the request needs: `read:claude_tag` for a read, `write:claude_tag` for a change.

- `claude_tag_writes_not_enabled` (HTTP status 403)

  Changes through the Claude Tag API are not enabled for the organization.

- `compliance_configuration_restricted` (HTTP status 403)

  The organization's compliance configuration does not let Claude Tag store anything new.

- `organization_level_scoped_api_key_required` (HTTP status 403)

  The credential is not a scoped API key that is bound at the organization level.

#### Example

```bash
curl https://api.anthropic.com/v1/organizations/claude_tag/bundles \
    -H 'anthropic-version: 2026-10-21' \
    -H 'anthropic-beta: experimental-claude-tag-2026-10-21' \
    -H "Authorization: Bearer $ANTHROPIC_API_KEY"
```

##### Response (200)

```json
{
  "data": [
    {
      "id": "id",
      "created_at": "2019-12-27T18:11:19.117Z",
      "description": "description",
      "display_name": "display_name",
      "instructions": "instructions",
      "type": "bundle",
      "updated_at": "2019-12-27T18:11:19.117Z"
    }
  ],
  "next_page": "next_page"
}
```

### Create Bundle

**POST** `/v1/organizations/claude_tag/bundles`

Create a Bundle. The new Bundle grants nothing and is not attached to anything. Two Bundles can have the same `display_name`, so sending the request again creates a second Bundle. After a timeout or a 5xx error, wait briefly, then list the Bundles before you send the request again. The request returns 400 if the organization already has 400 or more Bundles.
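
The list-before-retry advice can be sketched as follows. The helper names, the 30-second timeout, the three attempts, and the two-second wait are assumptions. The sketch also assumes that no Bundle had this name beforehand, that the name is plain ASCII with no JSON or regular-expression special characters, and that a just-created Bundle appears on the first page (the list is newest first).

```bash
BUNDLES_URL=https://api.anthropic.com/v1/organizations/claude_tag/bundles

# Hypothetical helper: curl with the shared headers (30-second timeout is an assumption).
claude_tag_curl() {
  curl -sS --max-time 30 "$@" \
      -H 'anthropic-version: 2026-10-21' \
      -H 'anthropic-beta: experimental-claude-tag-2026-10-21' \
      -H "Authorization: Bearer $ANTHROPIC_API_KEY"
}

# Hypothetical helper: create a Bundle, listing before each retry to avoid duplicates.
# Assumption: the name is plain ASCII and was not already in use.
create_bundle_once() {
  local name="$1" attempt response status listing
  for attempt in 1 2 3; do
    # -w appends the HTTP status on its own line (000 when no response arrived).
    response=$(claude_tag_curl -w '\n%{http_code}' "$BUNDLES_URL" \
        -H 'Content-Type: application/json' \
        -d "{\"display_name\": \"$name\"}") || true
    status=$(printf '%s\n' "$response" | tail -n 1)
    case "$status" in
      200) printf '%s\n' "$response" | sed '$d'; return 0 ;;
      000 | 5??) ;;   # outcome unknown: check the list before retrying
      *) printf '%s\n' "$response" >&2; return 1 ;;
    esac
    sleep 2
    # If the list itself fails, stop rather than risk creating a duplicate.
    listing=$(claude_tag_curl --fail "$BUNDLES_URL?limit=100") || return 1
    if printf '%s\n' "$listing" | grep -q "\"display_name\"[[:space:]]*:[[:space:]]*\"$name\""; then
      echo "already created: $name"
      return 0
    fi
  done
  return 1
}
```

Other 4xx responses, such as `bundle_limit_exceeded`, are returned immediately because this sketch only retries when the outcome is unknown.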

#### Headers

- `"anthropic-version": optional string`

  The version of the Claude API you want to use.

  Read more about versioning and our version history [here](https://platform.claude.com/docs/en/api/versioning?sdk=http).

- `"anthropic-beta": optional array of AnthropicBeta`

  This endpoint is in beta: requests must send `experimental-claude-tag-2026-10-21` in this header.

  - `string`

  - `"computer-use-2024-10-22"`

  - `"computer-use-2025-01-24"`

  - `"output-128k-2025-02-19"`

  - `"mcp-client-2025-04-04"`

  - `"mcp-client-2025-11-20"`

  - `"dev-full-thinking-2025-05-14"`

  - `"interleaved-thinking-2025-05-14"`

  - `"code-execution-2025-05-22"`

  - `"context-1m-2025-08-07"`

  - `"context-management-2025-06-27"`

  - `"model-context-window-exceeded-2025-08-26"`

  - `"fast-mode-2026-02-01"`

  - `"output-300k-2026-03-24"`

  - `"user-profiles-2026-03-24"`

  - `"user-profiles-2026-08-18"`

  - `"user-profiles-2026-09-04"`

  - `"advisor-tool-2026-03-01"`

  - `"managed-agents-2026-04-01"`

  - `"dreaming-2026-04-21"`

  - `"thinking-token-count-2026-05-13"`

  - `"server-side-fallback-2026-06-01"`

  - `"server-side-fallback-2026-07-01"`

  - `"fallback-credit-2026-06-01"`

  - `"fallback-credit-2026-07-01"`

  - `"agent-memory-2026-07-22"`

  - `"mid-conversation-tool-changes-2026-07-01"`

  - `"compact-2026-01-12"`

  - `"computer-use-2025-11-24"`

  - `"mcp-tunnels-2026-06-22"`

  - `"structured-outputs-2025-11-13"`

  - `"task-budgets-2026-03-13"`

  - `"thinking-display-updates-2026-08-18"`

  - `"mid-conversation-output-config-2026-07-01"`

  - `"thinking-binding-controls-2026-08-01"`

  - `"mid-conversation-system-clear-at-2026-08-21"`

  - `"compact-2026-09-04"`

  - `"inline-tools-2026-09-15"`

  - `"mcp-client-2026-09-15"`

  - `"ce-plugins-2026-09-01"`

  - `"spend-limit-reads-2026-09-26"`

  - `"telemetry-destinations-2026-08-11"`

  - `"webhooks-2026-10-07"`

  - `"admin-user-sign-out-2026-10-08"`

  - `"message-threads-2026-08-12"`

  - `"analytics-usage-cost-2026-08-24"`

  - `"experimental-claude-tag-2026-10-21"`

  - `"admin-ip-allowlist-2026-10-22"`

  - `"ce-claude-code-managed-settings-2026-10-06"`

  - `"ce-connectors-2026-09-16"`

  - `"ce-project-tags-2026-10-09"`

  - `"efs-2026-10-01"`

  - `"google-managed-data-controls-2026-09-01"`

  - `"mcp-client-2026-11-21"`

  - `"platform-efs-attestation-2026-11-05"`

  - `"resumption-2026-10-08"`

  - `"thinking-display-titles-2026-12-01"`

  - `"user-profiles-billing-2026-10-01"`

#### Body parameters

- `display_name: string`

  The Bundle's name: a single line of up to 200 bytes (UTF-8) that is not blank. Another Bundle can have the same name.

- `description: optional string or null`

  What the Bundle is for, up to 2,000 bytes (UTF-8). Leading and trailing white space is removed. If null or blank, the Bundle has no description.

- `instructions: optional string or null`

  Instructions for Claude, up to 10,000 bytes (UTF-8), added to the instructions of every session that can use the Bundle. If null or empty, the Bundle has no instructions.
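
These limits count UTF-8 bytes, not characters, so non-ASCII text reaches them sooner. The following is a minimal client-side check with hypothetical helper names. It assumes UTF-8 input and counts `description` before trimming, which is the conservative choice.

```bash
# Hypothetical helper: print the length of the argument in bytes.
byte_len() {
  printf '%s' "$1" | wc -c | tr -d ' '
}

# Hypothetical helper: succeed for a non-blank, single-line name of at most 200 bytes.
check_display_name() {
  case "$1" in
    *[![:space:]]*) ;;   # contains at least one non-space character
    *) return 1 ;;
  esac
  [ "$(printf '%s' "$1" | wc -l)" -eq 0 ] && [ "$(byte_len "$1")" -le 200 ]
}

# Assumption: description is counted before trimming, which is stricter than needed at worst.
check_description() { [ "$(byte_len "$1")" -le 2000 ]; }
check_bundle_instructions() { [ "$(byte_len "$1")" -le 10000 ]; }

byte_len 'café'   # prints 5: four characters, five UTF-8 bytes
```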

#### Returns

- `BetaClaudeTagBundle object`

  A named set of access grants that Claude can use in a Slack channel or a Slack workspace: connectors, Plugins, repositories, credentials, and domains. You can create and edit a Bundle in claude.ai or through this API, but you can change its connectors or delete it only in claude.ai.

  - `type: "bundle"`

  - `id: string`

    The Bundle's identifier. Starts with `capp_`.

  - `created_at: string`

    Time the Bundle was created.

    format: date-time

  - `description: string or null`

    What the Bundle is for. Null when it has none.

  - `display_name: string`

    The Bundle's name. Always set.

  - `instructions: string or null`

    Instructions for Claude, added to the instructions of every session that can use the Bundle. Null when it has none.

  - `updated_at: string`

    Time of the last change to the Bundle.

    format: date-time

#### Errors

Any method can also return the general [HTTP errors](https://platform.claude.com/docs/en/api/errors?sdk=http).

Each code below is the value of `error.details.error_code` in the response body.

- `bundle_limit_exceeded` (HTTP status 400)

  The organization has reached the limit on Bundles.

- `cmek_not_ruled_out` (HTTP status 400)

  The request is not supported for an organization that may use customer-managed encryption keys.

- `cmek_operation_unsupported` (HTTP status 400)

  The request is not supported for an organization that uses customer-managed encryption keys.

- `api_key_scope_missing` (HTTP status 403)

  The API key lacks the scope the request needs: `read:claude_tag` for a read, `write:claude_tag` for a change.

- `claude_tag_writes_not_enabled` (HTTP status 403)

  Changes through the Claude Tag API are not enabled for the organization.

- `compliance_configuration_restricted` (HTTP status 403)

  The organization's compliance configuration does not let Claude Tag store anything new.

- `organization_level_scoped_api_key_required` (HTTP status 403)

  The credential is not a scoped API key that is bound at the organization level.

- `remote_sessions_not_enabled` (HTTP status 403)

  Remote sessions are not enabled for the organization.

#### Example

```bash
curl https://api.anthropic.com/v1/organizations/claude_tag/bundles \
    -H 'Content-Type: application/json' \
    -H 'anthropic-version: 2026-10-21' \
    -H 'anthropic-beta: experimental-claude-tag-2026-10-21' \
    -H "Authorization: Bearer $ANTHROPIC_API_KEY" \
    -d '{
          "display_name": "display_name"
        }'
```

##### Response (200)

```json
{
  "id": "id",
  "created_at": "2019-12-27T18:11:19.117Z",
  "description": "description",
  "display_name": "display_name",
  "instructions": "instructions",
  "type": "bundle",
  "updated_at": "2019-12-27T18:11:19.117Z"
}
```

### Get Bundle

**GET** `/v1/organizations/claude_tag/bundles/{bundle_id}`

Get one Bundle. The response does not include what the Bundle grants. To read its Plugins, repositories, credentials (without any secret), and domains, use Get Bundle Plugins, Get Bundle Repositories, List Bundle Credentials, and List Bundle Domains.

#### Path parameters

- `bundle_id: string`

  The Bundle's identifier, starting with `capp_`.

#### Headers

- `"anthropic-version": optional string`

  The version of the Claude API you want to use.

  Read more about versioning and our version history [here](https://platform.claude.com/docs/en/api/versioning?sdk=http).

- `"anthropic-beta": optional array of AnthropicBeta`

  This endpoint is in beta: requests must send `experimental-claude-tag-2026-10-21` in this header.

  - `string`

  - `"computer-use-2024-10-22"`

  - `"computer-use-2025-01-24"`

  - `"output-128k-2025-02-19"`

  - `"mcp-client-2025-04-04"`

  - `"mcp-client-2025-11-20"`

  - `"dev-full-thinking-2025-05-14"`

  - `"interleaved-thinking-2025-05-14"`

  - `"code-execution-2025-05-22"`

  - `"context-1m-2025-08-07"`

  - `"context-management-2025-06-27"`

  - `"model-context-window-exceeded-2025-08-26"`

  - `"fast-mode-2026-02-01"`

  - `"output-300k-2026-03-24"`

  - `"user-profiles-2026-03-24"`

  - `"user-profiles-2026-08-18"`

  - `"user-profiles-2026-09-04"`

  - `"advisor-tool-2026-03-01"`

  - `"managed-agents-2026-04-01"`

  - `"dreaming-2026-04-21"`

  - `"thinking-token-count-2026-05-13"`

  - `"server-side-fallback-2026-06-01"`

  - `"server-side-fallback-2026-07-01"`

  - `"fallback-credit-2026-06-01"`

  - `"fallback-credit-2026-07-01"`

  - `"agent-memory-2026-07-22"`

  - `"mid-conversation-tool-changes-2026-07-01"`

  - `"compact-2026-01-12"`

  - `"computer-use-2025-11-24"`

  - `"mcp-tunnels-2026-06-22"`

  - `"structured-outputs-2025-11-13"`

  - `"task-budgets-2026-03-13"`

  - `"thinking-display-updates-2026-08-18"`

  - `"mid-conversation-output-config-2026-07-01"`

  - `"thinking-binding-controls-2026-08-01"`

  - `"mid-conversation-system-clear-at-2026-08-21"`

  - `"compact-2026-09-04"`

  - `"inline-tools-2026-09-15"`

  - `"mcp-client-2026-09-15"`

  - `"ce-plugins-2026-09-01"`

  - `"spend-limit-reads-2026-09-26"`

  - `"telemetry-destinations-2026-08-11"`

  - `"webhooks-2026-10-07"`

  - `"admin-user-sign-out-2026-10-08"`

  - `"message-threads-2026-08-12"`

  - `"analytics-usage-cost-2026-08-24"`

  - `"experimental-claude-tag-2026-10-21"`

  - `"admin-ip-allowlist-2026-10-22"`

  - `"ce-claude-code-managed-settings-2026-10-06"`

  - `"ce-connectors-2026-09-16"`

  - `"ce-project-tags-2026-10-09"`

  - `"efs-2026-10-01"`

  - `"google-managed-data-controls-2026-09-01"`

  - `"mcp-client-2026-11-21"`

  - `"platform-efs-attestation-2026-11-05"`

  - `"resumption-2026-10-08"`

  - `"thinking-display-titles-2026-12-01"`

  - `"user-profiles-billing-2026-10-01"`

#### Returns

- `BetaClaudeTagBundle object`

  A named set of access grants that Claude can use in a Slack channel or a Slack workspace: connectors, Plugins, repositories, credentials, and domains. You can create and edit a Bundle in claude.ai or through this API, but you can change its connectors or delete it only in claude.ai.

  - `type: "bundle"`

  - `id: string`

    The Bundle's identifier. Starts with `capp_`.

  - `created_at: string`

    Time the Bundle was created.

    format: date-time

  - `description: string or null`

    What the Bundle is for. Null when it has none.

  - `display_name: string`

    The Bundle's name. Always set.

  - `instructions: string or null`

    Instructions for Claude, added to the instructions of every session that can use the Bundle. Null when it has none.

  - `updated_at: string`

    Time of the last change to the Bundle.

    format: date-time

#### Errors

Any method can also return the general [HTTP errors](https://platform.claude.com/docs/en/api/errors?sdk=http).

Each code below is the value of `error.details.error_code` in the response body.

- `api_key_scope_missing` (HTTP status 403)

  The API key lacks the scope the request needs: `read:claude_tag` for a read, `write:claude_tag` for a change.

- `claude_tag_writes_not_enabled` (HTTP status 403)

  Changes through the Claude Tag API are not enabled for the organization.

- `compliance_configuration_restricted` (HTTP status 403)

  The organization's compliance configuration does not let Claude Tag store anything new.

- `organization_level_scoped_api_key_required` (HTTP status 403)

  The credential is not a scoped API key that is bound at the organization level.
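
A client can branch on `error.details.error_code` to tell these 403 responses apart. The following is a minimal sketch: `error_code` and `explain_error` are hypothetical helpers, the hint strings are illustrative, and the sample body is trimmed to the one field being read.

```bash
# Hypothetical helper: print the error code from a response body on stdin.
# Assumption: the key "error_code" appears at most once in the body.
error_code() {
  tr -d '\n' | sed -n 's/.*"error_code"[[:space:]]*:[[:space:]]*"\([a-z_]*\)".*/\1/p'
}

# Hypothetical helper: map the error code on stdin to a short hint.
explain_error() {
  case "$(error_code)" in
    api_key_scope_missing)
      echo 'use a key with the required scope' ;;
    organization_level_scoped_api_key_required)
      echo 'use an organization-level scoped API key' ;;
    claude_tag_writes_not_enabled | compliance_configuration_restricted)
      echo 'blocked at the organization level' ;;
    *)
      echo 'see the general HTTP errors' ;;
  esac
}

# Trimmed sample body; prints "use a key with the required scope".
echo '{"error": {"details": {"error_code": "api_key_scope_missing"}}}' | explain_error
```

The default branch covers responses that carry no `error_code` or a code not handled here.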

#### Example

```bash
curl https://api.anthropic.com/v1/organizations/claude_tag/bundles/$BUNDLE_ID \
    -H 'anthropic-version: 2026-10-21' \
    -H 'anthropic-beta: experimental-claude-tag-2026-10-21' \
    -H "Authorization: Bearer $ANTHROPIC_API_KEY"
```

##### Response (200)

```json
{
  "id": "id",
  "created_at": "2019-12-27T18:11:19.117Z",
  "description": "description",
  "display_name": "display_name",
  "instructions": "instructions",
  "type": "bundle",
  "updated_at": "2019-12-27T18:11:19.117Z"
}
```

### Update Bundle

**POST** `/v1/organizations/claude_tag/bundles/{bundle_id}`

Change a Bundle's name, description, or instructions. The update is partial: a field you leave out is unchanged. To clear `description` or `instructions`, send null or an empty string. When two updates conflict, the later one wins. Sessions that start after the change use the new instructions; sessions already running keep the ones they started with. Some Bundles are managed in claude.ai, and updating one returns HTTP status 400.
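
The sketch below contrasts leaving a field out with clearing it. `update_bundle` is a hypothetical wrapper around this endpoint, and the name `Support triage` is a made-up value.

```bash
# Hypothetical helper: POST a JSON body ($2) to a Bundle ($1) and print the response.
update_bundle() {
  curl -sS "https://api.anthropic.com/v1/organizations/claude_tag/bundles/$1" \
    -H 'Content-Type: application/json' \
    -H 'anthropic-version: 2026-10-21' \
    -H 'anthropic-beta: experimental-claude-tag-2026-10-21' \
    -H "Authorization: Bearer $ANTHROPIC_API_KEY" \
    -d "$2"
}

# Rename only: description and instructions are left out, so they are unchanged.
rename_body='{"display_name": "Support triage"}'

# Clear the description: the name and instructions are unchanged.
clear_body='{"description": null}'
```

For example, `update_bundle "$BUNDLE_ID" "$clear_body"` should return the Bundle with `description` set to null.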

#### Path parameters

- `bundle_id: string`

  The Bundle's identifier, starting with `capp_`.

#### Headers

- `"anthropic-version": optional string`

  The version of the Claude API you want to use.

  Read more about versioning and our version history [here](https://platform.claude.com/docs/en/api/versioning?sdk=http).

- `"anthropic-beta": optional array of AnthropicBeta`

  This endpoint is in beta: requests must send `experimental-claude-tag-2026-10-21` in this header.

  - `string`

  - `"computer-use-2024-10-22"`

  - `"computer-use-2025-01-24"`

  - `"output-128k-2025-02-19"`

  - `"mcp-client-2025-04-04"`

  - `"mcp-client-2025-11-20"`

  - `"dev-full-thinking-2025-05-14"`

  - `"interleaved-thinking-2025-05-14"`

  - `"code-execution-2025-05-22"`

  - `"context-1m-2025-08-07"`

  - `"context-management-2025-06-27"`

  - `"model-context-window-exceeded-2025-08-26"`

  - `"fast-mode-2026-02-01"`

  - `"output-300k-2026-03-24"`

  - `"user-profiles-2026-03-24"`

  - `"user-profiles-2026-08-18"`

  - `"user-profiles-2026-09-04"`

  - `"advisor-tool-2026-03-01"`

  - `"managed-agents-2026-04-01"`

  - `"dreaming-2026-04-21"`

  - `"thinking-token-count-2026-05-13"`

  - `"server-side-fallback-2026-06-01"`

  - `"server-side-fallback-2026-07-01"`

  - `"fallback-credit-2026-06-01"`

  - `"fallback-credit-2026-07-01"`

  - `"agent-memory-2026-07-22"`

  - `"mid-conversation-tool-changes-2026-07-01"`

  - `"compact-2026-01-12"`

  - `"computer-use-2025-11-24"`

  - `"mcp-tunnels-2026-06-22"`

  - `"structured-outputs-2025-11-13"`

  - `"task-budgets-2026-03-13"`

  - `"thinking-display-updates-2026-08-18"`

  - `"mid-conversation-output-config-2026-07-01"`

  - `"thinking-binding-controls-2026-08-01"`

  - `"mid-conversation-system-clear-at-2026-08-21"`

  - `"compact-2026-09-04"`

  - `"inline-tools-2026-09-15"`

  - `"mcp-client-2026-09-15"`

  - `"ce-plugins-2026-09-01"`

  - `"spend-limit-reads-2026-09-26"`

  - `"telemetry-destinations-2026-08-11"`

  - `"webhooks-2026-10-07"`

  - `"admin-user-sign-out-2026-10-08"`

  - `"message-threads-2026-08-12"`

  - `"analytics-usage-cost-2026-08-24"`

  - `"experimental-claude-tag-2026-10-21"`

  - `"admin-ip-allowlist-2026-10-22"`

  - `"ce-claude-code-managed-settings-2026-10-06"`

  - `"ce-connectors-2026-09-16"`

  - `"ce-project-tags-2026-10-09"`

  - `"efs-2026-10-01"`

  - `"google-managed-data-controls-2026-09-01"`

  - `"mcp-client-2026-11-21"`

  - `"platform-efs-attestation-2026-11-05"`

  - `"resumption-2026-10-08"`

  - `"thinking-display-titles-2026-12-01"`

  - `"user-profiles-billing-2026-10-01"`

#### Body parameters

- `description: optional string or null`

  What the Bundle is for, up to 2,000 bytes (UTF-8). Leading and trailing white space is removed. Null or blank clears it.

- `display_name: optional string`

  The Bundle's name: a single line of up to 200 bytes (UTF-8) that is not blank. Another Bundle can have the same name.

- `instructions: optional string or null`

  Instructions for Claude, up to 10,000 bytes (UTF-8), added to the instructions of every session that can use the Bundle. Null or an empty string clears them.
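
These limits count UTF-8 bytes, not characters, so non-ASCII text reaches them sooner. A client-side check might look like the sketch below. The helper names are hypothetical, the values are assumed to be UTF-8 encoded already, and the server's own validation remains authoritative.

```bash
# Hypothetical helper: print the length of $1 in bytes.
byte_len() {
  printf '%s' "$1" | wc -c | tr -d ' '
}

# Succeed when $1 has no newline, is not blank, and is at most 200 bytes.
valid_display_name() {
  [ "$(printf '%s' "$1" | wc -l | tr -d ' ')" -eq 0 ] &&
    [ -n "$(printf '%s' "$1" | tr -d '[:space:]')" ] &&
    [ "$(byte_len "$1")" -le 200 ]
}

# Assumption: measured before trimming, which is the conservative reading.
valid_description() { [ "$(byte_len "$1")" -le 2000 ]; }

valid_instructions() { [ "$(byte_len "$1")" -le 10000 ]; }

# Four characters, five bytes: prints 5.
byte_len "$(printf 'caf\303\251')"
```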

#### Returns

- `BetaClaudeTagBundle object`

  A named set of access grants that Claude can use in a Slack channel or workspace: connectors, Plugins, repositories, credentials, and domains. You can create and edit a Bundle in claude.ai or through this API. You can change its connectors or delete the Bundle only in claude.ai.

  - `type: "bundle"`

  - `id: string`

    The Bundle's identifier. Starts with `capp_`.

  - `created_at: string`

    Time the Bundle was created.

    format: date-time

  - `description: string or null`

    What the Bundle is for. Null when it has none.

  - `display_name: string`

    The Bundle's name. Always set.

  - `instructions: string or null`

    Instructions for Claude, added to the instructions of every session that can use the Bundle. Null when it has none.

  - `updated_at: string`

    Time of the last change to the Bundle.

    format: date-time

#### Errors

Any method can also return the general [HTTP errors](https://platform.claude.com/docs/en/api/errors?sdk=http).

Each code below is the value of `error.details.error_code` in the response body.

- `bundle_attachment_not_supported` (HTTP status 400)

  The Bundle has an attachment that this API cannot edit, so the Bundle can be changed only in claude.ai.

- `bundle_on_call` (HTTP status 400)

  This Bundle is managed in claude.ai and can't be changed through the API.

- `cmek_not_ruled_out` (HTTP status 400)

  The request is not supported for an organization that may use customer-managed encryption keys.

- `cmek_operation_unsupported` (HTTP status 400)

  The request is not supported for an organization that uses customer-managed encryption keys.

- `api_key_scope_missing` (HTTP status 403)

  The API key lacks the scope the request needs: `read:claude_tag` for a read, `write:claude_tag` for a change.

- `claude_tag_writes_not_enabled` (HTTP status 403)

  Changes through the Claude Tag API are not enabled for the organization.

- `compliance_configuration_restricted` (HTTP status 403)

  The organization's compliance configuration does not let Claude Tag store anything new.

- `organization_level_scoped_api_key_required` (HTTP status 403)

  The credential is not a scoped API key that is bound at the organization level.

- `remote_sessions_not_enabled` (HTTP status 403)

  Remote sessions are not enabled for the organization.

- `slack_channel_set_up_settings_conflict` (HTTP status 409)

  The request set up the channel, but something else then changed or removed it. No part of `settings` was stored.

#### Example

```bash
curl https://api.anthropic.com/v1/organizations/claude_tag/bundles/$BUNDLE_ID \
    -H 'Content-Type: application/json' \
    -H 'anthropic-version: 2026-10-21' \
    -H 'anthropic-beta: experimental-claude-tag-2026-10-21' \
    -H "Authorization: Bearer $ANTHROPIC_API_KEY" \
    -d '{}'
```

##### Response (200)

```json
{
  "id": "id",
  "created_at": "2019-12-27T18:11:19.117Z",
  "description": "description",
  "display_name": "display_name",
  "instructions": "instructions",
  "type": "bundle",
  "updated_at": "2019-12-27T18:11:19.117Z"
}
```

## Claude Tag › Bundles › Plugins

### Get Bundle Plugins

**GET** `/v1/organizations/claude_tag/bundles/{bundle_id}/plugins`

Get the identifiers of the Plugins a Bundle holds.

#### Path parameters

- `bundle_id: string`

  The Bundle's identifier, starting with `capp_`.

#### Headers

- `"anthropic-version": optional string`

  The version of the Claude API you want to use.

  Read more about versioning and our version history [here](https://platform.claude.com/docs/en/api/versioning?sdk=http).

- `"anthropic-beta": optional array of AnthropicBeta`

  This endpoint is in beta: requests must send `experimental-claude-tag-2026-10-21` in this header.

  - `string`

  - `"computer-use-2024-10-22"`

  - `"computer-use-2025-01-24"`

  - `"output-128k-2025-02-19"`

  - `"mcp-client-2025-04-04"`

  - `"mcp-client-2025-11-20"`

  - `"dev-full-thinking-2025-05-14"`

  - `"interleaved-thinking-2025-05-14"`

  - `"code-execution-2025-05-22"`

  - `"context-1m-2025-08-07"`

  - `"context-management-2025-06-27"`

  - `"model-context-window-exceeded-2025-08-26"`

  - `"fast-mode-2026-02-01"`

  - `"output-300k-2026-03-24"`

  - `"user-profiles-2026-03-24"`

  - `"user-profiles-2026-08-18"`

  - `"user-profiles-2026-09-04"`

  - `"advisor-tool-2026-03-01"`

  - `"managed-agents-2026-04-01"`

  - `"dreaming-2026-04-21"`

  - `"thinking-token-count-2026-05-13"`

  - `"server-side-fallback-2026-06-01"`

  - `"server-side-fallback-2026-07-01"`

  - `"fallback-credit-2026-06-01"`

  - `"fallback-credit-2026-07-01"`

  - `"agent-memory-2026-07-22"`

  - `"mid-conversation-tool-changes-2026-07-01"`

  - `"compact-2026-01-12"`

  - `"computer-use-2025-11-24"`

  - `"mcp-tunnels-2026-06-22"`

  - `"structured-outputs-2025-11-13"`

  - `"task-budgets-2026-03-13"`

  - `"thinking-display-updates-2026-08-18"`

  - `"mid-conversation-output-config-2026-07-01"`

  - `"thinking-binding-controls-2026-08-01"`

  - `"mid-conversation-system-clear-at-2026-08-21"`

  - `"compact-2026-09-04"`

  - `"inline-tools-2026-09-15"`

  - `"mcp-client-2026-09-15"`

  - `"ce-plugins-2026-09-01"`

  - `"spend-limit-reads-2026-09-26"`

  - `"telemetry-destinations-2026-08-11"`

  - `"webhooks-2026-10-07"`

  - `"admin-user-sign-out-2026-10-08"`

  - `"message-threads-2026-08-12"`

  - `"analytics-usage-cost-2026-08-24"`

  - `"experimental-claude-tag-2026-10-21"`

  - `"admin-ip-allowlist-2026-10-22"`

  - `"ce-claude-code-managed-settings-2026-10-06"`

  - `"ce-connectors-2026-09-16"`

  - `"ce-project-tags-2026-10-09"`

  - `"efs-2026-10-01"`

  - `"google-managed-data-controls-2026-09-01"`

  - `"mcp-client-2026-11-21"`

  - `"platform-efs-attestation-2026-11-05"`

  - `"resumption-2026-10-08"`

  - `"thinking-display-titles-2026-12-01"`

  - `"user-profiles-billing-2026-10-01"`

#### Returns

- `BetaClaudeTagBundlePlugins object`

  The Plugins a Bundle holds, which load in the sessions that can use the Bundle.

  - `type: "bundle_plugins"`

  - `bundle_id: string`

    The Bundle's identifier. Starts with `capp_`.

  - `plugin_ids: array of string`

    The Plugins' identifiers, in the order the Bundle holds them. Each starts with `plugin_`, except that an entry added in claude.ai can have another form. Empty when the Bundle holds no Plugins.

#### Errors

Any method can also return the general [HTTP errors](https://platform.claude.com/docs/en/api/errors?sdk=http).

Each code below is the value of `error.details.error_code` in the response body.

- `api_key_scope_missing` (HTTP status 403)

  The API key lacks the scope the request needs: `read:claude_tag` for a read, `write:claude_tag` for a change.

- `claude_tag_writes_not_enabled` (HTTP status 403)

  Changes through the Claude Tag API are not enabled for the organization.

- `compliance_configuration_restricted` (HTTP status 403)

  The organization's compliance configuration does not let Claude Tag store anything new.

- `organization_level_scoped_api_key_required` (HTTP status 403)

  The credential is not a scoped API key that is bound at the organization level.

#### Example

```bash
curl https://api.anthropic.com/v1/organizations/claude_tag/bundles/$BUNDLE_ID/plugins \
    -H 'anthropic-version: 2026-10-21' \
    -H 'anthropic-beta: experimental-claude-tag-2026-10-21' \
    -H "Authorization: Bearer $ANTHROPIC_API_KEY"
```

##### Response (200)

```json
{
  "bundle_id": "capp_011CZkZjLP1cWxj5EtMmdgbq",
  "plugin_ids": [
    "plugin_01JyHfbRkZvD1gW7oTqXc3Ne"
  ],
  "type": "bundle_plugins"
}
```

### Update Bundle Plugins

**POST** `/v1/organizations/claude_tag/bundles/{bundle_id}/plugins`

Replace the Plugins a Bundle holds. `plugin_ids` replaces the whole list: null or an empty list clears it, and leaving it out changes nothing. Each Plugin the update adds must be available to the organization; a Plugin the Bundle already holds can always be kept. When two updates conflict, the later one wins. Some Bundles are managed in claude.ai, and updating one returns HTTP status 400.
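
Because the update replaces the whole list, adding one Plugin means reading the current list and sending it back with the new identifier appended. A minimal sketch, assuming `jq` is installed; `api`, `with_plugin`, and `add_plugin` are hypothetical helpers.

```bash
# Hypothetical helper: call the API with the shared headers; fail on HTTP errors.
api() {
  curl -fsS "$@" \
    -H 'anthropic-version: 2026-10-21' \
    -H 'anthropic-beta: experimental-claude-tag-2026-10-21' \
    -H "Authorization: Bearer $ANTHROPIC_API_KEY"
}

# Read a bundle_plugins object on stdin and print an update body that also holds $1.
# Existing entries are kept as they are, in their original order.
with_plugin() {
  jq -c --arg id "$1" \
    '{plugin_ids: (.plugin_ids | if any(.[]; . == $id) then . else . + [$id] end)}'
}

# Add Plugin $2 to Bundle $1. Stop if the read fails, so nothing is overwritten.
add_plugin() {
  url="https://api.anthropic.com/v1/organizations/claude_tag/bundles/$1/plugins"
  current=$(api "$url") || return 1
  body=$(printf '%s' "$current" | with_plugin "$2") || return 1
  api "$url" -H 'Content-Type: application/json' -d "$body"
}
```

The read and the write are separate requests, so a change someone else makes between them is overwritten.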

#### Path parameters

- `bundle_id: string`

  The Bundle's identifier, starting with `capp_`.

#### Headers

- `"anthropic-version": optional string`

  The version of the Claude API you want to use.

  Read more about versioning and our version history [here](https://platform.claude.com/docs/en/api/versioning?sdk=http).

- `"anthropic-beta": optional array of AnthropicBeta`

  This endpoint is in beta: requests must send `experimental-claude-tag-2026-10-21` in this header.

  - `string`

  - `"computer-use-2024-10-22"`

  - `"computer-use-2025-01-24"`

  - `"output-128k-2025-02-19"`

  - `"mcp-client-2025-04-04"`

  - `"mcp-client-2025-11-20"`

  - `"dev-full-thinking-2025-05-14"`

  - `"interleaved-thinking-2025-05-14"`

  - `"code-execution-2025-05-22"`

  - `"context-1m-2025-08-07"`

  - `"context-management-2025-06-27"`

  - `"model-context-window-exceeded-2025-08-26"`

  - `"fast-mode-2026-02-01"`

  - `"output-300k-2026-03-24"`

  - `"user-profiles-2026-03-24"`

  - `"user-profiles-2026-08-18"`

  - `"user-profiles-2026-09-04"`

  - `"advisor-tool-2026-03-01"`

  - `"managed-agents-2026-04-01"`

  - `"dreaming-2026-04-21"`

  - `"thinking-token-count-2026-05-13"`

  - `"server-side-fallback-2026-06-01"`

  - `"server-side-fallback-2026-07-01"`

  - `"fallback-credit-2026-06-01"`

  - `"fallback-credit-2026-07-01"`

  - `"agent-memory-2026-07-22"`

  - `"mid-conversation-tool-changes-2026-07-01"`

  - `"compact-2026-01-12"`

  - `"computer-use-2025-11-24"`

  - `"mcp-tunnels-2026-06-22"`

  - `"structured-outputs-2025-11-13"`

  - `"task-budgets-2026-03-13"`

  - `"thinking-display-updates-2026-08-18"`

  - `"mid-conversation-output-config-2026-07-01"`

  - `"thinking-binding-controls-2026-08-01"`

  - `"mid-conversation-system-clear-at-2026-08-21"`

  - `"compact-2026-09-04"`

  - `"inline-tools-2026-09-15"`

  - `"mcp-client-2026-09-15"`

  - `"ce-plugins-2026-09-01"`

  - `"spend-limit-reads-2026-09-26"`

  - `"telemetry-destinations-2026-08-11"`

  - `"webhooks-2026-10-07"`

  - `"admin-user-sign-out-2026-10-08"`

  - `"message-threads-2026-08-12"`

  - `"analytics-usage-cost-2026-08-24"`

  - `"experimental-claude-tag-2026-10-21"`

  - `"admin-ip-allowlist-2026-10-22"`

  - `"ce-claude-code-managed-settings-2026-10-06"`

  - `"ce-connectors-2026-09-16"`

  - `"ce-project-tags-2026-10-09"`

  - `"efs-2026-10-01"`

  - `"google-managed-data-controls-2026-09-01"`

  - `"mcp-client-2026-11-21"`

  - `"platform-efs-attestation-2026-11-05"`

  - `"resumption-2026-10-08"`

  - `"thinking-display-titles-2026-12-01"`

  - `"user-profiles-billing-2026-10-01"`

#### Body parameters

- `plugin_ids: optional array of string or null`

  The Plugins the Bundle should hold. This value replaces the whole list. Each entry the update adds is an identifier starting with `plugin_`; entries the Bundle already holds can be sent back as they are. When the update adds an entry, the list can hold at most 200 distinct entries. Null or an empty list clears it.

#### Returns

- `BetaClaudeTagBundlePlugins object`

  The Plugins a Bundle holds, which load in the sessions that can use the Bundle.

  - `type: "bundle_plugins"`

  - `bundle_id: string`

    The Bundle's identifier. Starts with `capp_`.

  - `plugin_ids: array of string`

    The Plugins' identifiers, in the order the Bundle holds them. Each starts with `plugin_`, except that an entry added in claude.ai can have another form. Empty when the Bundle holds no Plugins.

#### Errors

Any method can also return the general [HTTP errors](https://platform.claude.com/docs/en/api/errors?sdk=http).

Each code below is the value of `error.details.error_code` in the response body.

- `bundle_attachment_not_supported` (HTTP status 400)

  The Bundle has an attachment that this API cannot edit, so the Bundle can be changed only in claude.ai.

- `bundle_on_call` (HTTP status 400)

  This Bundle is managed in claude.ai and can't be changed through the API.

- `cmek_not_ruled_out` (HTTP status 400)

  The request is not supported for an organization that may use customer-managed encryption keys.

- `cmek_operation_unsupported` (HTTP status 400)

  The request is not supported for an organization that uses customer-managed encryption keys.

- `plugin_limit_exceeded` (HTTP status 400)

  The update adds an entry, and the list would hold more than the limit of 200 distinct entries.

- `plugin_not_available` (HTTP status 400)

  The update adds a Plugin that is not available to the organization.

- `api_key_scope_missing` (HTTP status 403)

  The API key lacks the scope the request needs: `read:claude_tag` for a read, `write:claude_tag` for a change.

- `claude_tag_writes_not_enabled` (HTTP status 403)

  Changes through the Claude Tag API are not enabled for the organization.

- `compliance_configuration_restricted` (HTTP status 403)

  The organization's compliance configuration does not let Claude Tag store anything new.

- `organization_level_scoped_api_key_required` (HTTP status 403)

  The credential is not a scoped API key that is bound at the organization level.

- `remote_sessions_not_enabled` (HTTP status 403)

  Remote sessions are not enabled for the organization.

- `slack_channel_set_up_settings_conflict` (HTTP status 409)

  The request set up the channel, but something else then changed or removed it. No part of `settings` was stored.

#### Example

```bash
curl https://api.anthropic.com/v1/organizations/claude_tag/bundles/$BUNDLE_ID/plugins \
    -H 'Content-Type: application/json' \
    -H 'anthropic-version: 2026-10-21' \
    -H 'anthropic-beta: experimental-claude-tag-2026-10-21' \
    -H "Authorization: Bearer $ANTHROPIC_API_KEY" \
    -d '{
          "plugin_ids": [
            "plugin_01JyHfbRkZvD1gW7oTqXc3Ne"
          ]
        }'
```

##### Response (200)

```json
{
  "bundle_id": "capp_011CZkZjLP1cWxj5EtMmdgbq",
  "plugin_ids": [
    "plugin_01JyHfbRkZvD1gW7oTqXc3Ne"
  ],
  "type": "bundle_plugins"
}
```

## Claude Tag › Bundles › Repositories

### Get Bundle Repositories

**GET** `/v1/organizations/claude_tag/bundles/{bundle_id}/repositories`

Get the GitHub repositories, by their current names, to which a Bundle grants Claude write or read-only access. The response omits access to a personal account's repositories and access that Claude's GitHub App cannot currently use.

#### Path parameters

- `bundle_id: string`

  The Bundle's identifier, starting with `capp_`.

#### Headers

- `"anthropic-version": optional string`

  The version of the Claude API you want to use.

  Read more about versioning and our version history [here](https://platform.claude.com/docs/en/api/versioning?sdk=http).

- `"anthropic-beta": optional array of AnthropicBeta`

  This endpoint is in beta: requests must send `experimental-claude-tag-2026-10-21` in this header.

  - `string`

  - `"computer-use-2024-10-22"`

  - `"computer-use-2025-01-24"`

  - `"output-128k-2025-02-19"`

  - `"mcp-client-2025-04-04"`

  - `"mcp-client-2025-11-20"`

  - `"dev-full-thinking-2025-05-14"`

  - `"interleaved-thinking-2025-05-14"`

  - `"code-execution-2025-05-22"`

  - `"context-1m-2025-08-07"`

  - `"context-management-2025-06-27"`

  - `"model-context-window-exceeded-2025-08-26"`

  - `"fast-mode-2026-02-01"`

  - `"output-300k-2026-03-24"`

  - `"user-profiles-2026-03-24"`

  - `"user-profiles-2026-08-18"`

  - `"user-profiles-2026-09-04"`

  - `"advisor-tool-2026-03-01"`

  - `"managed-agents-2026-04-01"`

  - `"dreaming-2026-04-21"`

  - `"thinking-token-count-2026-05-13"`

  - `"server-side-fallback-2026-06-01"`

  - `"server-side-fallback-2026-07-01"`

  - `"fallback-credit-2026-06-01"`

  - `"fallback-credit-2026-07-01"`

  - `"agent-memory-2026-07-22"`

  - `"mid-conversation-tool-changes-2026-07-01"`

  - `"compact-2026-01-12"`

  - `"computer-use-2025-11-24"`

  - `"mcp-tunnels-2026-06-22"`

  - `"structured-outputs-2025-11-13"`

  - `"task-budgets-2026-03-13"`

  - `"thinking-display-updates-2026-08-18"`

  - `"mid-conversation-output-config-2026-07-01"`

  - `"thinking-binding-controls-2026-08-01"`

  - `"mid-conversation-system-clear-at-2026-08-21"`

  - `"compact-2026-09-04"`

  - `"inline-tools-2026-09-15"`

  - `"mcp-client-2026-09-15"`

  - `"ce-plugins-2026-09-01"`

  - `"spend-limit-reads-2026-09-26"`

  - `"telemetry-destinations-2026-08-11"`

  - `"webhooks-2026-10-07"`

  - `"admin-user-sign-out-2026-10-08"`

  - `"message-threads-2026-08-12"`

  - `"analytics-usage-cost-2026-08-24"`

  - `"experimental-claude-tag-2026-10-21"`

  - `"admin-ip-allowlist-2026-10-22"`

  - `"ce-claude-code-managed-settings-2026-10-06"`

  - `"ce-connectors-2026-09-16"`

  - `"ce-project-tags-2026-10-09"`

  - `"efs-2026-10-01"`

  - `"google-managed-data-controls-2026-09-01"`

  - `"mcp-client-2026-11-21"`

  - `"platform-efs-attestation-2026-11-05"`

  - `"resumption-2026-10-08"`

  - `"thinking-display-titles-2026-12-01"`

  - `"user-profiles-billing-2026-10-01"`

#### Returns

- `BetaClaudeTagBundleRepositories object`

  The GitHub repositories to which a Bundle grants Claude write or read-only access.

  - `type: "bundle_repositories"`

  - `bundle_id: string`

    The Bundle's identifier, starting with `capp_`.

  - `read_only_repositories: array of string`

    The repositories with read-only access, spelled and sorted like `repositories`. A repository with write access is only in `repositories`.

  - `repositories: array of string`

    The repositories with write access. Each entry has the form `owner/repo`, or `owner/*` for every repository Claude's GitHub App reaches in that GitHub organization, prefixed with `host/` on a GitHub Enterprise host. Each entry uses GitHub's current spelling, and the list is sorted by code point after lowercasing.
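
To compare a local list with a response, it helps to sort it the same way. The sketch below reproduces the described order under the assumption that entries are ASCII; `sort_repos` is a hypothetical helper and the repository names are made up.

```bash
# Hypothetical helper: sort stdin lines by code point after lowercasing,
# keeping each entry's original spelling. Assumption: entries are ASCII.
sort_repos() {
  awk '{ print tolower($0) "\t" $0 }' | LC_ALL=C sort | cut -f2-
}

# Prints acme-labs/*, acme/api, Acme/Web (one per line).
printf '%s\n' 'acme/api' 'Acme/Web' 'acme-labs/*' | sort_repos
```

`acme-labs/*` comes first because `-` (U+002D) precedes `/` (U+002F). `LC_ALL=C` keeps `sort` from applying locale collation rules.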

#### Errors

Any method can also return the general [HTTP errors](https://platform.claude.com/docs/en/api/errors?sdk=http).

Each code below is the value of `error.details.error_code` in the response body.

- `api_key_scope_missing` (HTTP status 403)

  The API key lacks the scope the request needs: `read:claude_tag` for a read, `write:claude_tag` for a change.

- `claude_tag_writes_not_enabled` (HTTP status 403)

  Changes through the Claude Tag API are not enabled for the organization.

- `compliance_configuration_restricted` (HTTP status 403)

  The organization's compliance configuration does not let Claude Tag store anything new.

- `organization_level_scoped_api_key_required` (HTTP status 403)

  The credential is not a scoped API key that is bound at the organization level.

#### Example

```bash
curl https://api.anthropic.com/v1/organizations/claude_tag/bundles/$BUNDLE_ID/repositories \
    -H 'anthropic-version: 2026-10-21' \
    -H 'anthropic-beta: experimental-claude-tag-2026-10-21' \
    -H "Authorization: Bearer $ANTHROPIC_API_KEY"
```

##### Response (200)

```json
{
  "bundle_id": "capp_011CZkZjLP1cWxj5EtMmdgbq",
  "read_only_repositories": [
    "acme/docs"
  ],
  "repositories": [
    "acme/api",
    "acme-labs/*"
  ],
  "type": "bundle_repositories"
}
```

### Update Bundle Repositories

**POST** `/v1/organizations/claude_tag/bundles/{bundle_id}/repositories`

Replace the GitHub repositories to which a Bundle grants Claude write or read-only access. A list you leave out is unchanged, and null or an empty list clears it. To move a repository from one list to the other, send both lists. Each entry the list does not already hold must be available to the organization. Access that a read does not return is left as it is, with one exception: adding `owner/*` removes access to any repository in that GitHub organization that Claude's GitHub App no longer reaches. When two updates conflict, the later one wins. Some Bundles are managed in claude.ai, and updating one returns HTTP status 400.
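
Moving a repository from write access to read-only access can be sketched as one read followed by one update that carries both lists. This assumes `jq` is installed and that the repository is listed by its own name rather than covered by an `owner/*` entry; `api`, `to_read_only`, and `make_read_only` are hypothetical helpers.

```bash
# Hypothetical helper: call the API with the shared headers; fail on HTTP errors.
api() {
  curl -fsS "$@" \
    -H 'anthropic-version: 2026-10-21' \
    -H 'anthropic-beta: experimental-claude-tag-2026-10-21' \
    -H "Authorization: Bearer $ANTHROPIC_API_KEY"
}

# Read a bundle_repositories object on stdin and print an update body in which
# $1 is only in read_only_repositories. Names are matched without regard to case.
# Assumption: $1 is not covered by an owner/* entry.
to_read_only() {
  jq -c --arg repo "$1" '
    ($repo | ascii_downcase) as $key
    | {
        repositories: (.repositories | map(select(ascii_downcase != $key))),
        read_only_repositories:
          ((.read_only_repositories | map(select(ascii_downcase != $key))) + [$repo])
      }'
}

# Make repository $2 read-only in Bundle $1. Stop if the read fails.
make_read_only() {
  url="https://api.anthropic.com/v1/organizations/claude_tag/bundles/$1/repositories"
  current=$(api "$url") || return 1
  body=$(printf '%s' "$current" | to_read_only "$2") || return 1
  api "$url" -H 'Content-Type: application/json' -d "$body"
}
```

Sending only `read_only_repositories` for such a move fails with `repository_writable`.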

#### Path parameters

- `bundle_id: string`

  The Bundle's identifier, starting with `capp_`.

#### Headers

- `"anthropic-version": optional string`

  The version of the Claude API you want to use.

  Read more about versioning and our version history [here](https://platform.claude.com/docs/en/api/versioning?sdk=http).

- `"anthropic-beta": optional array of AnthropicBeta`

  This endpoint is in beta: requests must send `experimental-claude-tag-2026-10-21` in this header.

  - `string`

  - `"computer-use-2024-10-22"`

  - `"computer-use-2025-01-24"`

  - `"output-128k-2025-02-19"`

  - `"mcp-client-2025-04-04"`

  - `"mcp-client-2025-11-20"`

  - `"dev-full-thinking-2025-05-14"`

  - `"interleaved-thinking-2025-05-14"`

  - `"code-execution-2025-05-22"`

  - `"context-1m-2025-08-07"`

  - `"context-management-2025-06-27"`

  - `"model-context-window-exceeded-2025-08-26"`

  - `"fast-mode-2026-02-01"`

  - `"output-300k-2026-03-24"`

  - `"user-profiles-2026-03-24"`

  - `"user-profiles-2026-08-18"`

  - `"user-profiles-2026-09-04"`

  - `"advisor-tool-2026-03-01"`

  - `"managed-agents-2026-04-01"`

  - `"dreaming-2026-04-21"`

  - `"thinking-token-count-2026-05-13"`

  - `"server-side-fallback-2026-06-01"`

  - `"server-side-fallback-2026-07-01"`

  - `"fallback-credit-2026-06-01"`

  - `"fallback-credit-2026-07-01"`

  - `"agent-memory-2026-07-22"`

  - `"mid-conversation-tool-changes-2026-07-01"`

  - `"compact-2026-01-12"`

  - `"computer-use-2025-11-24"`

  - `"mcp-tunnels-2026-06-22"`

  - `"structured-outputs-2025-11-13"`

  - `"task-budgets-2026-03-13"`

  - `"thinking-display-updates-2026-08-18"`

  - `"mid-conversation-output-config-2026-07-01"`

  - `"thinking-binding-controls-2026-08-01"`

  - `"mid-conversation-system-clear-at-2026-08-21"`

  - `"compact-2026-09-04"`

  - `"inline-tools-2026-09-15"`

  - `"mcp-client-2026-09-15"`

  - `"ce-plugins-2026-09-01"`

  - `"spend-limit-reads-2026-09-26"`

  - `"telemetry-destinations-2026-08-11"`

  - `"webhooks-2026-10-07"`

  - `"admin-user-sign-out-2026-10-08"`

  - `"message-threads-2026-08-12"`

  - `"analytics-usage-cost-2026-08-24"`

  - `"experimental-claude-tag-2026-10-21"`

  - `"admin-ip-allowlist-2026-10-22"`

  - `"ce-claude-code-managed-settings-2026-10-06"`

  - `"ce-connectors-2026-09-16"`

  - `"ce-project-tags-2026-10-09"`

  - `"efs-2026-10-01"`

  - `"google-managed-data-controls-2026-09-01"`

  - `"mcp-client-2026-11-21"`

  - `"platform-efs-attestation-2026-11-05"`

  - `"resumption-2026-10-08"`

  - `"thinking-display-titles-2026-12-01"`

  - `"user-profiles-billing-2026-10-01"`

#### Body parameters

- `read_only_repositories: optional array of string or null`

  The whole list of repositories with read-only access. Each entry the update adds has the form `owner/repo`. Order and letter case are ignored. At most 1,000 distinct entries when the update adds one. Null or an empty list clears it.

- `repositories: optional array of string or null`

  The whole list of repositories with write access, in the forms a read returns. Order and letter case are ignored. At most 1,000 distinct entries when the update adds one. Null or an empty list clears it.
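
The 1,000-entry limit applies only when the update adds an entry. A rough client-side check for one list is sketched below. `within_limit` is a hypothetical helper, and it assumes entries are counted per list after lowercasing; the server can still reject a request with `repository_limit_exceeded`.

```bash
# Hypothetical helper: $1 is the current list, $2 is the desired list,
# both one entry per line. Fails when $2 adds an entry and holds more than
# 1,000 distinct entries. Assumption: counted per list, ignoring letter case.
within_limit() {
  printf '%s\n--\n%s\n' "$1" "$2" | awk '
    $0 == "--"  { desired = 1; next }   # separator between the two lists
    !NF         { next }                # skip blank lines
                { key = tolower($0) }
    !desired    { held[key] = 1; next } # remember what the list already holds
    !seen[key]++ { distinct++; if (!(key in held)) added++ }
    END         { exit (added > 0 && distinct > 1000) }'
}

# A difference in letter case is not an addition: prints "ok".
within_limit 'acme/api' 'Acme/API' && echo ok
```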

#### Returns

- `BetaClaudeTagBundleRepositories object`

  The GitHub repositories to which a Bundle grants Claude write or read-only access.

  - `type: "bundle_repositories"`

  - `bundle_id: string`

    The Bundle's identifier, starting with `capp_`.

  - `read_only_repositories: array of string`

    The repositories with read-only access, spelled and sorted like `repositories`. A repository with write access is only in `repositories`.

  - `repositories: array of string`

    The repositories with write access. Each entry has the form `owner/repo`, or `owner/*` for every repository Claude's GitHub App reaches in that GitHub organization, prefixed with `host/` on a GitHub Enterprise host. Each entry uses GitHub's current spelling, and the list is sorted by code point after lowercasing.

#### Errors

Any method can also return the general [HTTP errors](https://platform.claude.com/docs/en/api/errors?sdk=http).

Each code below is the value of `error.details.error_code` in the response body.

- `bundle_attachment_not_supported` (HTTP status 400)

  The Bundle has an attachment that this API cannot edit, so the Bundle can be changed only in claude.ai.

- `bundle_on_call` (HTTP status 400)

  This Bundle is managed in claude.ai and can't be changed through the API.

- `cmek_not_ruled_out` (HTTP status 400)

  The request is not supported for an organization that may use customer-managed encryption keys.

- `cmek_operation_unsupported` (HTTP status 400)

  The request is not supported for an organization that uses customer-managed encryption keys.

- `repository_limit_exceeded` (HTTP status 400)

  The update adds an entry, and the request or the Bundle would hold more entries than the limit allows.

- `repository_not_available` (HTTP status 400)

  An added entry does not name anything that is available to the organization.

- `repository_read_only` (HTTP status 400)

  An entry added to `repositories` would raise read-only access that the Bundle grants to write access, and the request leaves out `read_only_repositories`.

- `repository_renamed` (HTTP status 400)

  An added entry is a former name of a repository that is available to the organization.

- `repository_writable` (HTTP status 400)

  An entry added to `read_only_repositories` names a repository to which the Bundle grants write access, and the request leaves out `repositories`.

- `api_key_scope_missing` (HTTP status 403)

  The API key lacks the scope the request needs: `read:claude_tag` for a read, `write:claude_tag` for a change.

- `claude_tag_writes_not_enabled` (HTTP status 403)

  Changes through the Claude Tag API are not enabled for the organization.

- `compliance_configuration_restricted` (HTTP status 403)

  The organization's compliance configuration does not let Claude Tag store anything new.

- `organization_level_scoped_api_key_required` (HTTP status 403)

  The credential is not a scoped API key that is bound at the organization level.

- `remote_sessions_not_enabled` (HTTP status 403)

  Remote sessions are not enabled for the organization.

- `slack_channel_set_up_settings_conflict` (HTTP status 409)

  The request set up the channel, but something else then changed or removed it. No part of `settings` was stored.

#### Example

```bash
curl https://api.anthropic.com/v1/organizations/claude_tag/bundles/$BUNDLE_ID/repositories \
    -H 'Content-Type: application/json' \
    -H 'anthropic-version: 2026-10-21' \
    -H 'anthropic-beta: experimental-claude-tag-2026-10-21' \
    -H "Authorization: Bearer $ANTHROPIC_API_KEY" \
    -d '{
          "read_only_repositories": [
            "acme/docs"
          ],
          "repositories": [
            "acme/api",
            "acme-labs/*"
          ]
        }'
```

##### Response (200)

```json
{
  "bundle_id": "capp_011CZkZjLP1cWxj5EtMmdgbq",
  "read_only_repositories": [
    "acme/docs"
  ],
  "repositories": [
    "acme/api",
    "acme-labs/*"
  ],
  "type": "bundle_repositories"
}
```

## Claude Tag › Bundles › Credentials

### List Bundle Credentials

**GET** `/v1/organizations/claude_tag/bundles/{bundle_id}/credentials`

List the credentials a Bundle holds, newest first by `created_at`. No secret is returned.

#### Path parameters

- `bundle_id: string`

  The Bundle's identifier, starting with `capp_`.

#### Query parameters

- `limit: optional number`

  Number of items to return per page, between 1 and 100. Defaults to 20.

  format: int32, maximum: 100

- `page: optional string`

  Opaque cursor from a previous response's `next_page`.

#### Headers

- `"anthropic-version": optional string`

  The version of the Claude API you want to use.

  Read more about [versioning and our version history](https://platform.claude.com/docs/en/api/versioning?sdk=http).

- `"anthropic-beta": optional array of AnthropicBeta`

  This endpoint is in beta: requests must send `experimental-claude-tag-2026-10-21` in this header.

  - `string`

  - `"computer-use-2024-10-22"`

  - `"computer-use-2025-01-24"`

  - `"output-128k-2025-02-19"`

  - `"mcp-client-2025-04-04"`

  - `"mcp-client-2025-11-20"`

  - `"dev-full-thinking-2025-05-14"`

  - `"interleaved-thinking-2025-05-14"`

  - `"code-execution-2025-05-22"`

  - `"context-1m-2025-08-07"`

  - `"context-management-2025-06-27"`

  - `"model-context-window-exceeded-2025-08-26"`

  - `"fast-mode-2026-02-01"`

  - `"output-300k-2026-03-24"`

  - `"user-profiles-2026-03-24"`

  - `"user-profiles-2026-08-18"`

  - `"user-profiles-2026-09-04"`

  - `"advisor-tool-2026-03-01"`

  - `"managed-agents-2026-04-01"`

  - `"dreaming-2026-04-21"`

  - `"thinking-token-count-2026-05-13"`

  - `"server-side-fallback-2026-06-01"`

  - `"server-side-fallback-2026-07-01"`

  - `"fallback-credit-2026-06-01"`

  - `"fallback-credit-2026-07-01"`

  - `"agent-memory-2026-07-22"`

  - `"mid-conversation-tool-changes-2026-07-01"`

  - `"compact-2026-01-12"`

  - `"computer-use-2025-11-24"`

  - `"mcp-tunnels-2026-06-22"`

  - `"structured-outputs-2025-11-13"`

  - `"task-budgets-2026-03-13"`

  - `"thinking-display-updates-2026-08-18"`

  - `"mid-conversation-output-config-2026-07-01"`

  - `"thinking-binding-controls-2026-08-01"`

  - `"mid-conversation-system-clear-at-2026-08-21"`

  - `"compact-2026-09-04"`

  - `"inline-tools-2026-09-15"`

  - `"mcp-client-2026-09-15"`

  - `"ce-plugins-2026-09-01"`

  - `"spend-limit-reads-2026-09-26"`

  - `"telemetry-destinations-2026-08-11"`

  - `"webhooks-2026-10-07"`

  - `"admin-user-sign-out-2026-10-08"`

  - `"message-threads-2026-08-12"`

  - `"analytics-usage-cost-2026-08-24"`

  - `"experimental-claude-tag-2026-10-21"`

  - `"admin-ip-allowlist-2026-10-22"`

  - `"ce-claude-code-managed-settings-2026-10-06"`

  - `"ce-connectors-2026-09-16"`

  - `"ce-project-tags-2026-10-09"`

  - `"efs-2026-10-01"`

  - `"google-managed-data-controls-2026-09-01"`

  - `"mcp-client-2026-11-21"`

  - `"platform-efs-attestation-2026-11-05"`

  - `"resumption-2026-10-08"`

  - `"thinking-display-titles-2026-12-01"`

  - `"user-profiles-billing-2026-10-01"`

#### Returns

- `data: array of BetaClaudeTagBundleCredential`

  Credentials on this page, newest first.

  - `type: "bundle_credential"`

  - `id: string`

    The credential's identifier. Starts with `apc_`.

  - `allowed_hosts: array of string`

    The hosts the credential is sent to. An entry is a hostname, or `*.` followed by a domain. A `*.` entry covers the hosts under that domain but not the domain itself. Never empty.

  - `auth: BetaClaudeTagBundleCredentialAuth`

    How the credential authenticates.

    - `BetaClaudeTagBundleCredentialBearerAuth object`

      The credential sends fixed headers.

      - `type: "bearer"`

      - `headers: array of BetaClaudeTagBundleCredentialHeader`

        The headers it sends. Their values are never returned.

        - `name: string`

          The header's name.

    - `BetaClaudeTagBundleCredentialBasicAuth object`

      The credential sends a username and password by HTTP Basic authentication. Neither is returned.

      - `type: "basic"`

    - `BetaClaudeTagBundleCredentialAnthropicOIDCAuth object`

      A credential of the type `anthropic_oidc`, which is managed in claude.ai.

      - `type: "anthropic_oidc"`

    - `BetaClaudeTagBundleCredentialAWSSigV4Auth object`

      A credential of the type `aws_sigv4`, which is managed in claude.ai.

      - `type: "aws_sigv4"`

    - `BetaClaudeTagBundleCredentialBodyParamAuth object`

      A credential of the type `body_param`, which is managed in claude.ai.

      - `type: "body_param"`

    - `BetaClaudeTagBundleCredentialGCPServiceAccountKeyAuth object`

      An access token that Claude Tag gets with a Google Cloud service-account key.

      - `type: "gcp_service_account_key"`

      - `scope: string`

        The scope of its access tokens.

      - `subject: string or null`

        The email address of the Google Workspace user it acts as. Null when it acts as the service account.

    - `BetaClaudeTagBundleCredentialMCPOAuthAuth object`

      A credential of the type `mcp_oauth`, which is managed in claude.ai.

      - `type: "mcp_oauth"`

    - `BetaClaudeTagBundleCredentialOAuth2AuthorizationCodeAuth object`

      A credential of the type `oauth2_authorization_code`, which is managed in claude.ai.

      - `type: "oauth2_authorization_code"`

    - `BetaClaudeTagBundleCredentialOAuth2ClientCredentialsAuth object`

      A credential of the type `oauth2_client_credentials`, which is managed in claude.ai.

      - `type: "oauth2_client_credentials"`

    - `BetaClaudeTagBundleCredentialOAuth2JWTBearerAuth object`

      An access token that Claude Tag gets with a signed JWT (RFC 7523).

      - `type: "oauth2_jwt_bearer"`

      - `audience: string`

        The JWT's `aud` claim.

      - `issuer: string`

        The JWT's `iss` claim.

      - `jwt_lifetime_seconds: number`

        How many seconds each JWT is valid.

        format: int32

      - `scope: string or null`

        The JWT's `scope` claim. Null when it has none.

      - `subject: string or null`

        The JWT's `sub` claim. Null when it has none.

      - `token_endpoint: string`

        The URL that exchanges the JWT for an access token.

    - `BetaClaudeTagBundleCredentialGCPIAPAuth object`

      A credential of the type `gcp_iap`, which is managed in claude.ai.

      - `type: "gcp_iap"`

  - `bundle_id: string`

    The Bundle's identifier. Starts with `capp_`.

  - `created_at: string`

    Time the credential was created.

    format: date-time

  - `display_name: string`

    The credential's name. Always set.

  - `last_used_at: string or null`

    Time the credential was last sent. Null when it has never been sent. The value can lag behind the most recent use.

    format: date-time

  - `path_prefixes: array of string or null`

    The prefixes of the paths the credential is sent to. Empty when every path is allowed. Null when `read_only` is true.

  - `read_only: boolean`

    True when this API cannot update or delete the credential. A person can change it in claude.ai instead.

  - `updated_at: string`

    Time of the last change to the credential.

    format: date-time

- `next_page: string or null`

  Cursor for the next page. Null on the last page.
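
The `allowed_hosts` and `path_prefixes` rules above can be sketched as local checks. This is an approximation, not the service's matcher: it uses plain string prefixes for paths, and a `*.` entry covers subdomains at any depth. The names `host_allowed` and `path_allowed` are hypothetical.

```bash
# Hypothetical: host_allowed HOST ENTRY...
# Succeeds when HOST matches one of the allowed_hosts entries.
host_allowed() {
  local host="$1" entry domain
  shift
  for entry in "$@"; do
    case $entry in
      '*.'*)
        domain=${entry#??}  # drop the leading "*."
        # Require something before ".domain", so the bare domain does not match.
        # Subdomains at any depth are covered.
        case $host in ?*."$domain") return 0 ;; esac
        ;;
      *)
        if [ "$host" = "$entry" ]; then return 0; fi
        ;;
    esac
  done
  return 1
}

# Hypothetical: path_allowed PATH [PREFIX...]
# No prefixes means every path is allowed.
path_allowed() {
  local req_path="$1" prefix
  shift
  if [ "$#" -eq 0 ]; then return 0; fi
  for prefix in "$@"; do
    # A plain string prefix comparison.
    case $req_path in "$prefix"*) return 0 ;; esac
  done
  return 1
}
```

With these checks, `host_allowed api.example.com '*.example.com'` succeeds and `host_allowed example.com '*.example.com'` fails.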

#### Errors

Any method can also return the general [HTTP errors](https://platform.claude.com/docs/en/api/errors?sdk=http).

Each code below is the value of `error.details.error_code` in the response body.

- `api_key_scope_missing` (HTTP status 403)

  The API key lacks the scope the request needs: `read:claude_tag` for a read, `write:claude_tag` for a change.

- `claude_tag_writes_not_enabled` (HTTP status 403)

  Changes through the Claude Tag API are not enabled for the organization.

- `compliance_configuration_restricted` (HTTP status 403)

  The organization's compliance configuration does not let Claude Tag store anything new.

- `organization_level_scoped_api_key_required` (HTTP status 403)

  The credential that authenticates the request is not a scoped API key bound at the organization level.

#### Example

```bash
curl https://api.anthropic.com/v1/organizations/claude_tag/bundles/$BUNDLE_ID/credentials \
    -H 'anthropic-version: 2026-10-21' \
    -H 'anthropic-beta: experimental-claude-tag-2026-10-21' \
    -H "Authorization: Bearer $ANTHROPIC_API_KEY"
```

##### Response (200)

```json
{
  "data": [
    {
      "id": "apc_01SvpyRQK3nN6eH9uhRA7n1q",
      "allowed_hosts": [
        "api.example.com"
      ],
      "auth": {
        "headers": [
          {
            "name": "Authorization"
          }
        ],
        "type": "bearer"
      },
      "bundle_id": "capp_011CZkZjLP1cWxj5EtMmdgbq",
      "created_at": "2026-12-09T18:00:00Z",
      "display_name": "Internal billing API",
      "last_used_at": null,
      "path_prefixes": [
        "/api/v1/"
      ],
      "read_only": false,
      "type": "bundle_credential",
      "updated_at": "2026-12-09T18:00:00Z"
    }
  ],
  "next_page": "next_page"
}
```
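
To read every page, pass each response's `next_page` back as `page` until it is null. A minimal sketch, assuming `jq` is installed; the name `list_credential_ids` is hypothetical.

```bash
# Hypothetical helper: print the id of every credential in the Bundle.
# Assumption: jq is available for JSON parsing.
list_credential_ids() {
  local page="" body
  while :; do
    # -G sends the data as query parameters; page is added only when it is set.
    body=$(curl -sS --fail -G \
      "https://api.anthropic.com/v1/organizations/claude_tag/bundles/$BUNDLE_ID/credentials" \
      -H 'anthropic-version: 2026-10-21' \
      -H 'anthropic-beta: experimental-claude-tag-2026-10-21' \
      -H "Authorization: Bearer $ANTHROPIC_API_KEY" \
      --data-urlencode 'limit=100' \
      ${page:+--data-urlencode "page=$page"}) || return 1
    printf '%s\n' "$body" | jq -r '.data[].id'
    # A null next_page becomes an empty string and ends the loop.
    page=$(printf '%s\n' "$body" | jq -r '.next_page // empty')
    [ -n "$page" ] || break
  done
}
```

The cursor is opaque, so the sketch URL-encodes it and passes it back unchanged.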

### Create Bundle Credential

**POST** `/v1/organizations/claude_tag/bundles/{bundle_id}/credentials`

Add a credential to a Bundle. Sessions that use the Bundle can then reach the credential's hosts and paths with any HTTP method, and Claude Tag adds the credential to those requests. In an Anthropic-hosted environment, this does not apply to Claude's fetch tool, or to API requests and Git operations on GitHub.

The secret is not tested against the service, and no response returns it. You can resend the request after a timeout or a 5xx response: it returns 409 if the credential was already stored.
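
The retry behavior can be sketched as a loop that resends on a timeout or 5xx. It assumes that the 409 for an already stored credential carries `credential_already_exists`. The name `create_credential`, the three attempts, the 30-second timeout, and the backoff are illustrative choices.

```bash
# Hypothetical helper: create_credential BODY_FILE
# Resends after a transport failure or 5xx. Attempt count and delays are illustrative.
create_credential() {
  local body_file="$1" attempt response code
  for attempt in 1 2 3; do
    # -w appends the HTTP status code on its own line; 000 marks a curl failure.
    response=$(curl -sS --max-time 30 -w '\n%{http_code}' \
      "https://api.anthropic.com/v1/organizations/claude_tag/bundles/$BUNDLE_ID/credentials" \
      -H 'Content-Type: application/json' \
      -H 'anthropic-version: 2026-10-21' \
      -H 'anthropic-beta: experimental-claude-tag-2026-10-21' \
      -H "Authorization: Bearer $ANTHROPIC_API_KEY" \
      -d @"$body_file") || response=000
    code=$(printf '%s\n' "$response" | tail -n 1)
    case $code in
      200) return 0 ;;
      000|5??) sleep "$attempt" ;;
      409)
        # Assumption: on a retry, this code means an earlier attempt was stored.
        case $response in
          *credential_already_exists*)
            if [ "$attempt" -gt 1 ]; then return 0; fi
            ;;
        esac
        return 1
        ;;
      *) return 1 ;;
    esac
  done
  return 1
}
```

A 409 on the first attempt is treated as a failure, since it points to a conflict that existed before the call. After a retry succeeds this way, listing the Bundle's credentials gives you the new identifier.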

#### Path parameters

- `bundle_id: string`

  The Bundle's identifier, starting with `capp_`.

#### Headers

- `"anthropic-version": optional string`

  The version of the Claude API you want to use.

  Read more about [versioning and our version history](https://platform.claude.com/docs/en/api/versioning?sdk=http).

- `"anthropic-beta": optional array of AnthropicBeta`

  This endpoint is in beta: requests must send `experimental-claude-tag-2026-10-21` in this header.

  - `string`

  - `"computer-use-2024-10-22"`

  - `"computer-use-2025-01-24"`

  - `"output-128k-2025-02-19"`

  - `"mcp-client-2025-04-04"`

  - `"mcp-client-2025-11-20"`

  - `"dev-full-thinking-2025-05-14"`

  - `"interleaved-thinking-2025-05-14"`

  - `"code-execution-2025-05-22"`

  - `"context-1m-2025-08-07"`

  - `"context-management-2025-06-27"`

  - `"model-context-window-exceeded-2025-08-26"`

  - `"fast-mode-2026-02-01"`

  - `"output-300k-2026-03-24"`

  - `"user-profiles-2026-03-24"`

  - `"user-profiles-2026-08-18"`

  - `"user-profiles-2026-09-04"`

  - `"advisor-tool-2026-03-01"`

  - `"managed-agents-2026-04-01"`

  - `"dreaming-2026-04-21"`

  - `"thinking-token-count-2026-05-13"`

  - `"server-side-fallback-2026-06-01"`

  - `"server-side-fallback-2026-07-01"`

  - `"fallback-credit-2026-06-01"`

  - `"fallback-credit-2026-07-01"`

  - `"agent-memory-2026-07-22"`

  - `"mid-conversation-tool-changes-2026-07-01"`

  - `"compact-2026-01-12"`

  - `"computer-use-2025-11-24"`

  - `"mcp-tunnels-2026-06-22"`

  - `"structured-outputs-2025-11-13"`

  - `"task-budgets-2026-03-13"`

  - `"thinking-display-updates-2026-08-18"`

  - `"mid-conversation-output-config-2026-07-01"`

  - `"thinking-binding-controls-2026-08-01"`

  - `"mid-conversation-system-clear-at-2026-08-21"`

  - `"compact-2026-09-04"`

  - `"inline-tools-2026-09-15"`

  - `"mcp-client-2026-09-15"`

  - `"ce-plugins-2026-09-01"`

  - `"spend-limit-reads-2026-09-26"`

  - `"telemetry-destinations-2026-08-11"`

  - `"webhooks-2026-10-07"`

  - `"admin-user-sign-out-2026-10-08"`

  - `"message-threads-2026-08-12"`

  - `"analytics-usage-cost-2026-08-24"`

  - `"experimental-claude-tag-2026-10-21"`

  - `"admin-ip-allowlist-2026-10-22"`

  - `"ce-claude-code-managed-settings-2026-10-06"`

  - `"ce-connectors-2026-09-16"`

  - `"ce-project-tags-2026-10-09"`

  - `"efs-2026-10-01"`

  - `"google-managed-data-controls-2026-09-01"`

  - `"mcp-client-2026-11-21"`

  - `"platform-efs-attestation-2026-11-05"`

  - `"resumption-2026-10-08"`

  - `"thinking-display-titles-2026-12-01"`

  - `"user-profiles-billing-2026-10-01"`

#### Body parameters

- `allowed_hosts: array of string`

  The hosts to send the credential to. 1 to 100 entries. An entry is a hostname, or `*.` followed by a domain.

- `auth: BetaClaudeTagBundleCredentialAuthParam`

  How the credential authenticates.

  - `BetaClaudeTagBundleCredentialBearerAuthParam object`

    Send fixed headers. Each replaces a header of the same name that the session sent.

    - `type: "bearer"`

    - `headers: array of BetaClaudeTagBundleCredentialHeaderParam`

      The headers to send, 1 to 16.

      - `name: string`

        An HTTP header name, up to 128 bytes.

      - `value: string`

        The header's full value, including any scheme, as in `Bearer sk_...`. Up to 8,192 bytes. Never returned.

  - `BetaClaudeTagBundleCredentialBasicAuthParam object`

    Send a username and password by HTTP Basic authentication.

    - `type: "basic"`

    - `password: string`

      The password, up to 8,192 bytes. It can be empty. Never returned.

    - `username: string`

      The username, 1 to 512 bytes. Never returned.

  - `BetaClaudeTagBundleCredentialGCPServiceAccountKeyAuthParam object`

    Send an access token that Claude Tag gets with a Google Cloud service-account key.

    - `type: "gcp_service_account_key"`

    - `key: string`

      The JSON key file of a Google Cloud service account. Never returned.

    - `scope: string`

      One or more OAuth scopes, separated by spaces.

    - `subject: optional string or null`

      The email address of the Google Workspace user to act as. When null, the credential acts as the service account.

  - `BetaClaudeTagBundleCredentialOAuth2JWTBearerAuthParam object`

    Send an access token that Claude Tag gets with a signed JWT (RFC 7523).

    - `type: "oauth2_jwt_bearer"`

    - `audience: string`

      The JWT's `aud` claim.

    - `issuer: string`

      The JWT's `iss` claim.

    - `private_key: string`

      An unencrypted RSA private key in PEM format. Never returned.

    - `token_endpoint: string`

      The HTTPS URL that exchanges the JWT for an access token.

    - `jwt_lifetime_seconds: optional number or null`

      How many seconds each JWT is valid, 1 to 3,600. Defaults to 300.

      format: int32

    - `scope: optional string or null`

      The JWT's `scope` claim. When null, the claim is not sent.

    - `subject: optional string or null`

      The JWT's `sub` claim. When null, the claim is not sent.

- `display_name: string`

  A single-line name, up to 255 characters.

- `path_prefixes: optional array of string or null`

  The prefixes of the paths to send the credential to. Up to 8 entries of up to 128 bytes each, and each must start with `/`. Null or an empty list allows every path.
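
The `path_prefixes` limits can be checked before the request is sent. A minimal sketch that covers only the limits listed above, so the service may still refuse a value for other reasons. The name `valid_path_prefixes` is hypothetical.

```bash
# Hypothetical helper: valid_path_prefixes [PREFIX...]
# Checks only the documented limits: count, byte length, and leading slash.
valid_path_prefixes() {
  local prefix bytes
  [ "$#" -le 8 ] || return 1
  for prefix in "$@"; do
    case $prefix in /*) ;; *) return 1 ;; esac
    # The limit is in bytes, so count bytes rather than characters.
    bytes=$(printf '%s' "$prefix" | wc -c)
    [ $bytes -le 128 ] || return 1
  done
  return 0
}
```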

#### Returns

- `BetaClaudeTagBundleCredential object`

  A secret a Bundle holds for an outside service. Claude Tag adds it to the requests that a session sends to that service, and does not give it to the session.

  - `type: "bundle_credential"`

  - `id: string`

    The credential's identifier. Starts with `apc_`.

  - `allowed_hosts: array of string`

    The hosts the credential is sent to. An entry is a hostname, or `*.` followed by a domain. A `*.` entry covers the hosts under that domain but not the domain itself. Never empty.

  - `auth: BetaClaudeTagBundleCredentialAuth`

    How the credential authenticates.

    - `BetaClaudeTagBundleCredentialBearerAuth object`

      The credential sends fixed headers.

      - `type: "bearer"`

      - `headers: array of BetaClaudeTagBundleCredentialHeader`

        The headers it sends. Their values are never returned.

        - `name: string`

          The header's name.

    - `BetaClaudeTagBundleCredentialBasicAuth object`

      The credential sends a username and password by HTTP Basic authentication. Neither is returned.

      - `type: "basic"`

    - `BetaClaudeTagBundleCredentialAnthropicOIDCAuth object`

      A credential of the type `anthropic_oidc`, which is managed in claude.ai.

      - `type: "anthropic_oidc"`

    - `BetaClaudeTagBundleCredentialAWSSigV4Auth object`

      A credential of the type `aws_sigv4`, which is managed in claude.ai.

      - `type: "aws_sigv4"`

    - `BetaClaudeTagBundleCredentialBodyParamAuth object`

      A credential of the type `body_param`, which is managed in claude.ai.

      - `type: "body_param"`

    - `BetaClaudeTagBundleCredentialGCPServiceAccountKeyAuth object`

      An access token that Claude Tag gets with a Google Cloud service-account key.

      - `type: "gcp_service_account_key"`

      - `scope: string`

        The scope of its access tokens.

      - `subject: string or null`

        The email address of the Google Workspace user it acts as. Null when it acts as the service account.

    - `BetaClaudeTagBundleCredentialMCPOAuthAuth object`

      A credential of the type `mcp_oauth`, which is managed in claude.ai.

      - `type: "mcp_oauth"`

    - `BetaClaudeTagBundleCredentialOAuth2AuthorizationCodeAuth object`

      A credential of the type `oauth2_authorization_code`, which is managed in claude.ai.

      - `type: "oauth2_authorization_code"`

    - `BetaClaudeTagBundleCredentialOAuth2ClientCredentialsAuth object`

      A credential of the type `oauth2_client_credentials`, which is managed in claude.ai.

      - `type: "oauth2_client_credentials"`

    - `BetaClaudeTagBundleCredentialOAuth2JWTBearerAuth object`

      An access token that Claude Tag gets with a signed JWT (RFC 7523).

      - `type: "oauth2_jwt_bearer"`

      - `audience: string`

        The JWT's `aud` claim.

      - `issuer: string`

        The JWT's `iss` claim.

      - `jwt_lifetime_seconds: number`

        How many seconds each JWT is valid.

        format: int32

      - `scope: string or null`

        The JWT's `scope` claim. Null when it has none.

      - `subject: string or null`

        The JWT's `sub` claim. Null when it has none.

      - `token_endpoint: string`

        The URL that exchanges the JWT for an access token.

    - `BetaClaudeTagBundleCredentialGCPIAPAuth object`

      A credential of the type `gcp_iap`, which is managed in claude.ai.

      - `type: "gcp_iap"`

  - `bundle_id: string`

    The Bundle's identifier. Starts with `capp_`.

  - `created_at: string`

    Time the credential was created.

    format: date-time

  - `display_name: string`

    The credential's name. Always set.

  - `last_used_at: string or null`

    Time the credential was last sent. Null when it has never been sent. The value can lag behind the most recent use.

    format: date-time

  - `path_prefixes: array of string or null`

    The prefixes of the paths the credential is sent to. Empty when every path is allowed. Null when `read_only` is true.

  - `read_only: boolean`

    True when this API cannot update or delete the credential. A person can change it in claude.ai instead.

  - `updated_at: string`

    Time of the last change to the credential.

    format: date-time

#### Errors

Any method can also return the general [HTTP errors](https://platform.claude.com/docs/en/api/errors?sdk=http).

Each code below is the value of `error.details.error_code` in the response body.

- `bundle_attachment_not_supported` (HTTP status 400)

  The Bundle has an attachment this API does not support editing, so the Bundle can be changed only in claude.ai.

- `bundle_on_call` (HTTP status 400)

  This Bundle is managed in claude.ai and can't be changed through the API.

- `cmek_not_ruled_out` (HTTP status 400)

  The request is not supported for an organization that may use customer-managed encryption keys.

- `cmek_operation_unsupported` (HTTP status 400)

  The request is not supported for an organization that uses customer-managed encryption keys.

- `credential_auth_required` (HTTP status 400)

  The update omits the secret, and it either lets the credential match a request that it did not match before or changes a setting in `auth`.

- `credential_host_not_allowed` (HTTP status 400)

  The request includes a host that no credential may reach.

- `credential_host_restricted` (HTTP status 400)

  The organization has a network rule that blocks requests to a host in the request or requires approval for them.

- `credential_limit_exceeded` (HTTP status 400)

  The Bundle holds as many credentials as it can. Only a create returns this.

- `api_key_scope_missing` (HTTP status 403)

  The API key lacks the scope the request needs: `read:claude_tag` for a read, `write:claude_tag` for a change.

- `claude_tag_writes_not_enabled` (HTTP status 403)

  Changes through the Claude Tag API are not enabled for the organization.

- `compliance_configuration_restricted` (HTTP status 403)

  The organization's compliance configuration does not let Claude Tag store anything new.

- `organization_level_scoped_api_key_required` (HTTP status 403)

  The credential that authenticates the request is not a scoped API key bound at the organization level.

- `remote_sessions_not_enabled` (HTTP status 403)

  Remote sessions are not enabled for the organization.

- `credential_already_exists` (HTTP status 409)

  Another credential of the Bundle has the same `allowed_hosts` and `path_prefixes`.

- `credential_host_in_use` (HTTP status 409)

  `allowed_hosts` covers a host that a read-only credential of the Bundle also covers.
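
A script can branch on `error.details.error_code` rather than on the HTTP status alone. A minimal sketch, assuming `jq` is installed; the function names, the grouping of codes, and the suggested steps are illustrative.

```bash
# Hypothetical: read an error response on stdin and print its error_code, if any.
# Assumption: jq is available.
error_code() {
  jq -r '.error.details.error_code // empty'
}

# Hypothetical: map an error_code to a suggested next step.
next_step() {
  case $1 in
    bundle_attachment_not_supported|bundle_on_call)
      echo "change the Bundle in claude.ai" ;;
    api_key_scope_missing|organization_level_scoped_api_key_required)
      echo "use a different API key" ;;
    credential_host_not_allowed|credential_host_restricted|credential_host_in_use)
      echo "review allowed_hosts" ;;
    credential_already_exists)
      echo "reuse or update the existing credential" ;;
    *)
      echo "inspect the response" ;;
  esac
}
```

With a saved response, the two combine as `next_step "$(error_code < response.json)"`.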

#### Example

```bash
curl https://api.anthropic.com/v1/organizations/claude_tag/bundles/$BUNDLE_ID/credentials \
    -H 'Content-Type: application/json' \
    -H 'anthropic-version: 2026-10-21' \
    -H 'anthropic-beta: experimental-claude-tag-2026-10-21' \
    -H "Authorization: Bearer $ANTHROPIC_API_KEY" \
    -d '{
          "allowed_hosts": [
            "api.example.com"
          ],
          "auth": {
            "headers": [
              {
                "name": "Authorization",
                "value": "Bearer YOUR_TOKEN"
              }
            ],
            "type": "bearer"
          },
          "display_name": "Internal billing API",
          "path_prefixes": [
            "/api/v1/"
          ]
        }'
```

##### Response (200)

```json
{
  "id": "apc_01SvpyRQK3nN6eH9uhRA7n1q",
  "allowed_hosts": [
    "api.example.com"
  ],
  "auth": {
    "headers": [
      {
        "name": "Authorization"
      }
    ],
    "type": "bearer"
  },
  "bundle_id": "capp_011CZkZjLP1cWxj5EtMmdgbq",
  "created_at": "2026-12-09T18:00:00Z",
  "display_name": "Internal billing API",
  "last_used_at": null,
  "path_prefixes": [
    "/api/v1/"
  ],
  "read_only": false,
  "type": "bundle_credential",
  "updated_at": "2026-12-09T18:00:00Z"
}
```
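
An `oauth2_jwt_bearer` credential needs its PEM key as a single JSON string, with line breaks escaped. A minimal sketch that prints such a request body, assuming a PEM file with LF line endings. The name `jwt_bearer_body` and the host, issuer, audience, endpoint, and display name are placeholders.

```bash
# Hypothetical helper: jwt_bearer_body PEM_FILE
# Prints a create request body. All URLs and names are placeholders.
jwt_bearer_body() {
  local key
  # Replace each line break with a literal \n. Assumption: LF line endings,
  # and no quotes or backslashes in the PEM text.
  key=$(awk '{ printf "%s\\n", $0 }' "$1")
  cat <<EOF
{
  "allowed_hosts": ["api.example.com"],
  "auth": {
    "type": "oauth2_jwt_bearer",
    "audience": "https://auth.example.com",
    "issuer": "example-client-id",
    "private_key": "$key",
    "token_endpoint": "https://auth.example.com/oauth2/token"
  },
  "display_name": "Example JWT bearer credential"
}
EOF
}
```

The output can be piped to curl with `-d @-` in place of the inline body. Because `jwt_lifetime_seconds` is left out, each JWT is valid for the default 300 seconds.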

### Get Bundle Credential

**GET** `/v1/organizations/claude_tag/bundles/{bundle_id}/credentials/{credential_id}`

Get one credential of a Bundle. No secret is returned.

#### Path parameters

- `bundle_id: string`

  The Bundle's identifier, starting with `capp_`.

- `credential_id: string`

  The credential's identifier, starting with `apc_`.

#### Headers

- `"anthropic-version": optional string`

  The version of the Claude API you want to use.

  Read more about [versioning and our version history](https://platform.claude.com/docs/en/api/versioning?sdk=http).

- `"anthropic-beta": optional array of AnthropicBeta`

  This endpoint is in beta: requests must send `experimental-claude-tag-2026-10-21` in this header.

  - `string`

  - `"computer-use-2024-10-22"`

  - `"computer-use-2025-01-24"`

  - `"output-128k-2025-02-19"`

  - `"mcp-client-2025-04-04"`

  - `"mcp-client-2025-11-20"`

  - `"dev-full-thinking-2025-05-14"`

  - `"interleaved-thinking-2025-05-14"`

  - `"code-execution-2025-05-22"`

  - `"context-1m-2025-08-07"`

  - `"context-management-2025-06-27"`

  - `"model-context-window-exceeded-2025-08-26"`

  - `"fast-mode-2026-02-01"`

  - `"output-300k-2026-03-24"`

  - `"user-profiles-2026-03-24"`

  - `"user-profiles-2026-08-18"`

  - `"user-profiles-2026-09-04"`

  - `"advisor-tool-2026-03-01"`

  - `"managed-agents-2026-04-01"`

  - `"dreaming-2026-04-21"`

  - `"thinking-token-count-2026-05-13"`

  - `"server-side-fallback-2026-06-01"`

  - `"server-side-fallback-2026-07-01"`

  - `"fallback-credit-2026-06-01"`

  - `"fallback-credit-2026-07-01"`

  - `"agent-memory-2026-07-22"`

  - `"mid-conversation-tool-changes-2026-07-01"`

  - `"compact-2026-01-12"`

  - `"computer-use-2025-11-24"`

  - `"mcp-tunnels-2026-06-22"`

  - `"structured-outputs-2025-11-13"`

  - `"task-budgets-2026-03-13"`

  - `"thinking-display-updates-2026-08-18"`

  - `"mid-conversation-output-config-2026-07-01"`

  - `"thinking-binding-controls-2026-08-01"`

  - `"mid-conversation-system-clear-at-2026-08-21"`

  - `"compact-2026-09-04"`

  - `"inline-tools-2026-09-15"`

  - `"mcp-client-2026-09-15"`

  - `"ce-plugins-2026-09-01"`

  - `"spend-limit-reads-2026-09-26"`

  - `"telemetry-destinations-2026-08-11"`

  - `"webhooks-2026-10-07"`

  - `"admin-user-sign-out-2026-10-08"`

  - `"message-threads-2026-08-12"`

  - `"analytics-usage-cost-2026-08-24"`

  - `"experimental-claude-tag-2026-10-21"`

  - `"admin-ip-allowlist-2026-10-22"`

  - `"ce-claude-code-managed-settings-2026-10-06"`

  - `"ce-connectors-2026-09-16"`

  - `"ce-project-tags-2026-10-09"`

  - `"efs-2026-10-01"`

  - `"google-managed-data-controls-2026-09-01"`

  - `"mcp-client-2026-11-21"`

  - `"platform-efs-attestation-2026-11-05"`

  - `"resumption-2026-10-08"`

  - `"thinking-display-titles-2026-12-01"`

  - `"user-profiles-billing-2026-10-01"`

#### Returns

- `BetaClaudeTagBundleCredential object`

  A secret a Bundle holds for an outside service. Claude Tag adds it to the requests that a session sends to that service, and does not give it to the session.

  - `type: "bundle_credential"`

  - `id: string`

    The credential's identifier. Starts with `apc_`.

  - `allowed_hosts: array of string`

    The hosts the credential is sent to. An entry is a hostname, or `*.` followed by a domain. A `*.` entry covers the hosts under that domain but not the domain itself. Never empty.

  - `auth: BetaClaudeTagBundleCredentialAuth`

    How the credential authenticates.

    - `BetaClaudeTagBundleCredentialBearerAuth object`

      The credential sends fixed headers.

      - `type: "bearer"`

      - `headers: array of BetaClaudeTagBundleCredentialHeader`

        The headers it sends. Their values are never returned.

        - `name: string`

          The header's name.

    - `BetaClaudeTagBundleCredentialBasicAuth object`

      The credential sends a username and password by HTTP Basic authentication. Neither is returned.

      - `type: "basic"`

    - `BetaClaudeTagBundleCredentialAnthropicOIDCAuth object`

      A credential of the type `anthropic_oidc`, which is managed in claude.ai.

      - `type: "anthropic_oidc"`

    - `BetaClaudeTagBundleCredentialAWSSigV4Auth object`

      A credential of the type `aws_sigv4`, which is managed in claude.ai.

      - `type: "aws_sigv4"`

    - `BetaClaudeTagBundleCredentialBodyParamAuth object`

      A credential of the type `body_param`, which is managed in claude.ai.

      - `type: "body_param"`

    - `BetaClaudeTagBundleCredentialGCPServiceAccountKeyAuth object`

      An access token that Claude Tag gets with a Google Cloud service-account key.

      - `type: "gcp_service_account_key"`

      - `scope: string`

        The scope of its access tokens.

      - `subject: string or null`

        The email address of the Google Workspace user it acts as. Null when it acts as the service account.

    - `BetaClaudeTagBundleCredentialMCPOAuthAuth object`

      A credential of the type `mcp_oauth`, which is managed in claude.ai.

      - `type: "mcp_oauth"`

    - `BetaClaudeTagBundleCredentialOAuth2AuthorizationCodeAuth object`

      A credential of the type `oauth2_authorization_code`, which is managed in claude.ai.

      - `type: "oauth2_authorization_code"`

    - `BetaClaudeTagBundleCredentialOAuth2ClientCredentialsAuth object`

      A credential of the type `oauth2_client_credentials`, which is managed in claude.ai.

      - `type: "oauth2_client_credentials"`

    - `BetaClaudeTagBundleCredentialOAuth2JWTBearerAuth object`

      An access token that Claude Tag gets with a signed JWT (RFC 7523).

      - `type: "oauth2_jwt_bearer"`

      - `audience: string`

        The JWT's `aud` claim.

      - `issuer: string`

        The JWT's `iss` claim.

      - `jwt_lifetime_seconds: number`

        How many seconds each JWT is valid.

        format: int32

      - `scope: string or null`

        The JWT's `scope` claim. Null when it has none.

      - `subject: string or null`

        The JWT's `sub` claim. Null when it has none.

      - `token_endpoint: string`

        The URL that exchanges the JWT for an access token.

    - `BetaClaudeTagBundleCredentialGCPIAPAuth object`

      A credential of the type `gcp_iap`, which is managed in claude.ai.

      - `type: "gcp_iap"`

  - `bundle_id: string`

    The Bundle's identifier. Starts with `capp_`.

  - `created_at: string`

    Time the credential was created.

    format: date-time

  - `display_name: string`

    The credential's name. Always set.

  - `last_used_at: string or null`

    Time the credential was last sent. Null when it has never been sent. The value can lag behind the most recent use.

    format: date-time

  - `path_prefixes: array of string or null`

    The prefixes of the paths the credential is sent to. Empty when every path is allowed. Null when `read_only` is true.

  - `read_only: boolean`

    True when this API cannot update or delete the credential. A person can change it in claude.ai instead.

  - `updated_at: string`

    Time of the last change to the credential.

    format: date-time

#### Errors

Any method can also return the general [HTTP errors](https://platform.claude.com/docs/en/api/errors?sdk=http).

Each code below is the value of `error.details.error_code` in the response body.

- `api_key_scope_missing` (HTTP status 403)

  The API key lacks the scope the request needs: `read:claude_tag` for a read, `write:claude_tag` for a change.

- `claude_tag_writes_not_enabled` (HTTP status 403)

  Changes through the Claude Tag API are not enabled for the organization.

- `compliance_configuration_restricted` (HTTP status 403)

  The organization's compliance configuration does not let Claude Tag store anything new.

- `organization_level_scoped_api_key_required` (HTTP status 403)

  The credential that authenticates the request is not a scoped API key bound at the organization level.

#### Example

```bash
curl https://api.anthropic.com/v1/organizations/claude_tag/bundles/$BUNDLE_ID/credentials/$CREDENTIAL_ID \
    -H 'anthropic-version: 2026-10-21' \
    -H 'anthropic-beta: experimental-claude-tag-2026-10-21' \
    -H "Authorization: Bearer $ANTHROPIC_API_KEY"
```

##### Response (200)

```json
{
  "id": "apc_01SvpyRQK3nN6eH9uhRA7n1q",
  "allowed_hosts": [
    "api.example.com"
  ],
  "auth": {
    "headers": [
      {
        "name": "Authorization"
      }
    ],
    "type": "bearer"
  },
  "bundle_id": "capp_011CZkZjLP1cWxj5EtMmdgbq",
  "created_at": "2026-12-09T18:00:00Z",
  "display_name": "Internal billing API",
  "last_used_at": null,
  "path_prefixes": [
    "/api/v1/"
  ],
  "read_only": false,
  "type": "bundle_credential",
  "updated_at": "2026-12-09T18:00:00Z"
}
```
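
Since this API cannot update or delete a read-only credential, a script may want to check `read_only` first. A minimal sketch, assuming `jq` is installed; the name `credential_is_editable` and the exit status 2 for a failed request are illustrative.

```bash
# Hypothetical helper: credential_is_editable CREDENTIAL_ID
# Succeeds when read_only is false. Returns 2 when the request itself fails.
credential_is_editable() {
  local body
  body=$(curl -sS --fail \
    "https://api.anthropic.com/v1/organizations/claude_tag/bundles/$BUNDLE_ID/credentials/$1" \
    -H 'anthropic-version: 2026-10-21' \
    -H 'anthropic-beta: experimental-claude-tag-2026-10-21' \
    -H "Authorization: Bearer $ANTHROPIC_API_KEY") || return 2
  # Assumption: jq is available. -e exits 1 when the result is false.
  printf '%s\n' "$body" | jq -e '.read_only == false' >/dev/null
}
```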

### Update Bundle Credential

**POST** `/v1/organizations/claude_tag/bundles/{bundle_id}/credentials/{credential_id}`

Change one of a Bundle's credentials. The credential keeps its identifier. A field you leave out is unchanged, and if any field is refused, no field is stored. You must include the secret if the update changes a setting in `auth` or lets the credential match requests that it did not match before. A credential whose `read_only` is true can be changed only in claude.ai.
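
The rule about the secret can be sketched with two updates: a rename, which needs no secret, and a wider host list, which does. The sketch assumes that the update body uses the same field names as the create body and that `allowed_hosts` replaces the stored list. The function names, the second host, and `SERVICE_TOKEN` are hypothetical.

```bash
# Hypothetical helper: update_credential JSON_BODY
update_credential() {
  curl -sS "https://api.anthropic.com/v1/organizations/claude_tag/bundles/$BUNDLE_ID/credentials/$CREDENTIAL_ID" \
    -H 'Content-Type: application/json' \
    -H 'anthropic-version: 2026-10-21' \
    -H 'anthropic-beta: experimental-claude-tag-2026-10-21' \
    -H "Authorization: Bearer $ANTHROPIC_API_KEY" \
    -d "$1"
}

# A rename matches no new requests, so the secret stays out.
# Assumption: the field name is the same as in the create body.
rename_credential() {
  update_credential '{"display_name": "Billing API"}'
}

# A new host matches new requests, so the secret is sent again.
# Assumptions: allowed_hosts replaces the stored list, and SERVICE_TOKEN
# holds no quotes or backslashes.
add_reports_host() {
  update_credential '{
    "allowed_hosts": ["api.example.com", "reports.example.com"],
    "auth": {
      "type": "bearer",
      "headers": [{"name": "Authorization", "value": "Bearer '"$SERVICE_TOKEN"'"}]
    }
  }'
}
```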

#### Path parameters

- `bundle_id: string`

  The Bundle's identifier, starting with `capp_`.

- `credential_id: string`

  The credential's identifier, starting with `apc_`.

#### Headers

- `"anthropic-version": optional string`

  The version of the Claude API you want to use.

  Read more about [versioning and our version history](https://platform.claude.com/docs/en/api/versioning?sdk=http).

- `"anthropic-beta": optional array of AnthropicBeta`

  This endpoint is in beta: requests must send `experimental-claude-tag-2026-10-21` in this header.

  - `string`

  - `"computer-use-2024-10-22"`

  - `"computer-use-2025-01-24"`

  - `"output-128k-2025-02-19"`

  - `"mcp-client-2025-04-04"`

  - `"mcp-client-2025-11-20"`

  - `"dev-full-thinking-2025-05-14"`

  - `"interleaved-thinking-2025-05-14"`

  - `"code-execution-2025-05-22"`

  - `"context-1m-2025-08-07"`

  - `"context-management-2025-06-27"`

  - `"model-context-window-exceeded-2025-08-26"`

  - `"fast-mode-2026-02-01"`

  - `"output-300k-2026-03-24"`

  - `"user-profiles-2026-03-24"`

  - `"user-profiles-2026-08-18"`

  - `"user-profiles-2026-09-04"`

  - `"advisor-tool-2026-03-01"`

  - `"managed-agents-2026-04-01"`

  - `"dreaming-2026-04-21"`

  - `"thinking-token-count-2026-05-13"`

  - `"server-side-fallback-2026-06-01"`

  - `"server-side-fallback-2026-07-01"`

  - `"fallback-credit-2026-06-01"`

  - `"fallback-credit-2026-07-01"`

  - `"agent-memory-2026-07-22"`

  - `"mid-conversation-tool-changes-2026-07-01"`

  - `"compact-2026-01-12"`

  - `"computer-use-2025-11-24"`

  - `"mcp-tunnels-2026-06-22"`

  - `"structured-outputs-2025-11-13"`

  - `"task-budgets-2026-03-13"`

  - `"thinking-display-updates-2026-08-18"`

  - `"mid-conversation-output-config-2026-07-01"`

  - `"thinking-binding-controls-2026-08-01"`

  - `"mid-conversation-system-clear-at-2026-08-21"`

  - `"compact-2026-09-04"`

  - `"inline-tools-2026-09-15"`

  - `"mcp-client-2026-09-15"`

  - `"ce-plugins-2026-09-01"`

  - `"spend-limit-reads-2026-09-26"`

  - `"telemetry-destinations-2026-08-11"`

  - `"webhooks-2026-10-07"`

  - `"admin-user-sign-out-2026-10-08"`

  - `"message-threads-2026-08-12"`

  - `"analytics-usage-cost-2026-08-24"`

  - `"experimental-claude-tag-2026-10-21"`

  - `"admin-ip-allowlist-2026-10-22"`

  - `"ce-claude-code-managed-settings-2026-10-06"`

  - `"ce-connectors-2026-09-16"`

  - `"ce-project-tags-2026-10-09"`

  - `"efs-2026-10-01"`

  - `"google-managed-data-controls-2026-09-01"`

  - `"mcp-client-2026-11-21"`

  - `"platform-efs-attestation-2026-11-05"`

  - `"resumption-2026-10-08"`

  - `"thinking-display-titles-2026-12-01"`

  - `"user-profiles-billing-2026-10-01"`

#### Body parameters

- `allowed_hosts: optional array of string`

  The hosts to send the credential to. The value replaces the whole list and has 1 to 100 entries. An entry is a hostname, or `*.` followed by a domain.

- `auth: optional BetaClaudeTagBundleCredentialAuthUpdate`

  How the credential authenticates. Its `type` must match the credential's current type. For `bearer` and `basic`, the value you send replaces the whole object. For `gcp_service_account_key` and `oauth2_jwt_bearer`, a field left out is unchanged.

  - `BetaClaudeTagBundleCredentialBearerAuthParam object`

    Send fixed headers. Each replaces a header of the same name that the session sent.

    - `type: "bearer"`

    - `headers: array of BetaClaudeTagBundleCredentialHeaderParam`

      The headers to send, 1 to 16.

      - `name: string`

        An HTTP header name, up to 128 bytes.

      - `value: string`

        The header's whole value, including any scheme, as in `Bearer sk_...`. Up to 8,192 bytes. Never returned.

  - `BetaClaudeTagBundleCredentialBasicAuthParam object`

    Send a username and password by HTTP Basic authentication.

    - `type: "basic"`

    - `password: string`

      The password, up to 8,192 bytes. It can be empty. Never returned.

    - `username: string`

      The username, 1 to 512 bytes. Never returned.

  - `BetaClaudeTagBundleCredentialGCPServiceAccountKeyAuthUpdate object`

    Send an access token that Claude Tag obtains with a Google Cloud service-account key. A field left out is unchanged.

    - `type: "gcp_service_account_key"`

    - `key: optional string`

      The JSON key file of a Google Cloud service account. Required when the update changes another field of `auth` or lets the credential match requests that it did not match before. Never returned.

    - `scope: optional string`

      One or more OAuth scopes, separated by spaces.

    - `subject: optional string or null`

      The email address of the Google Workspace user to act as. Null makes the credential act as the service account itself.

  - `BetaClaudeTagBundleCredentialOAuth2JWTBearerAuthUpdate object`

    Send an access token that Claude Tag obtains with a signed JWT (RFC 7523). A field left out is unchanged.

    - `type: "oauth2_jwt_bearer"`

    - `audience: optional string`

      The JWT's `aud` claim.

    - `issuer: optional string`

      The JWT's `iss` claim.

    - `jwt_lifetime_seconds: optional number or null`

      How many seconds each JWT is valid, 1 to 3,600. Null resets it to 300.

      format: int32

    - `private_key: optional string`

      An unencrypted RSA private key in PEM format. Required when the update changes another field of `auth` or lets the credential match requests that it did not match before. A new key sent alone keeps the current `token_endpoint`, so check that URL first. Never returned.

    - `scope: optional string or null`

      The JWT's `scope` claim. Null omits the claim.

    - `subject: optional string or null`

      The JWT's `sub` claim. Null omits the claim.

    - `token_endpoint: optional string`

      The HTTPS URL that exchanges the JWT for an access token.

- `display_name: optional string`

  A single-line name, up to 255 characters.

- `path_prefixes: optional array of string or null`

  The path prefixes to send the credential to. The value replaces the whole list and has up to 8 entries of up to 128 bytes each, each starting with `/`. Null or an empty list allows every path.
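
A partial `oauth2_jwt_bearer` update still needs `private_key` when it changes another field of `auth`. This sketch builds a body that resets `jwt_lifetime_seconds` and embeds a PEM file as a single JSON string. The function names and the file name `key.pem` are hypothetical, and the file is assumed to use LF line endings.

```bash
# Hypothetical helper: print a PEM file with each newline written as the
# JSON escape \n. Assumption: LF line endings, no quotes or backslashes.
pem_to_json_string() {
  awk '{ printf "%s%s", $0, "\\n" }' "$1"
}

# Hypothetical helper: null resets the lifetime to 300 seconds. That changes
# a field of auth, so the private key is sent with it.
jwt_update_body() {
  cat <<EOF
{
  "auth": {
    "type": "oauth2_jwt_bearer",
    "jwt_lifetime_seconds": null,
    "private_key": "$(pem_to_json_string "$1")"
  }
}
EOF
}

# Usage: jwt_update_body key.pem
```

Fields that the body leaves out, such as `issuer` and `token_endpoint`, keep their current values.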

#### Returns

- `BetaClaudeTagBundleCredential object`

  A secret a Bundle holds for an outside service. Claude Tag adds it to the requests that a session sends to that service, and does not give it to the session.

  - `type: "bundle_credential"`

  - `id: string`

    The credential's identifier. Starts with `apc_`.

  - `allowed_hosts: array of string`

    The hosts the credential is sent to. An entry is a hostname, or `*.` followed by a domain, which covers the hosts under that domain and not the domain itself. Never empty.

  - `auth: BetaClaudeTagBundleCredentialAuth`

    How the credential authenticates.

    - `BetaClaudeTagBundleCredentialBearerAuth object`

      The credential sends fixed headers.

      - `type: "bearer"`

      - `headers: array of BetaClaudeTagBundleCredentialHeader`

        The headers it sends. Their values are never returned.

        - `name: string`

          The header's name.

    - `BetaClaudeTagBundleCredentialBasicAuth object`

      The credential sends a username and password by HTTP Basic authentication. Neither is returned.

      - `type: "basic"`

    - `BetaClaudeTagBundleCredentialAnthropicOIDCAuth object`

      A credential of the type `anthropic_oidc`, which is managed in claude.ai.

      - `type: "anthropic_oidc"`

    - `BetaClaudeTagBundleCredentialAWSSigV4Auth object`

      A credential of the type `aws_sigv4`, which is managed in claude.ai.

      - `type: "aws_sigv4"`

    - `BetaClaudeTagBundleCredentialBodyParamAuth object`

      A credential of the type `body_param`, which is managed in claude.ai.

      - `type: "body_param"`

    - `BetaClaudeTagBundleCredentialGCPServiceAccountKeyAuth object`

      The credential sends an access token that Claude Tag obtains with a Google Cloud service-account key.

      - `type: "gcp_service_account_key"`

      - `scope: string`

        The scope of its access tokens.

      - `subject: string or null`

        The email address of the Google Workspace user it acts as. Null when it acts as the service account.

    - `BetaClaudeTagBundleCredentialMCPOAuthAuth object`

      A credential of the type `mcp_oauth`, which is managed in claude.ai.

      - `type: "mcp_oauth"`

    - `BetaClaudeTagBundleCredentialOAuth2AuthorizationCodeAuth object`

      A credential of the type `oauth2_authorization_code`, which is managed in claude.ai.

      - `type: "oauth2_authorization_code"`

    - `BetaClaudeTagBundleCredentialOAuth2ClientCredentialsAuth object`

      A credential of the type `oauth2_client_credentials`, which is managed in claude.ai.

      - `type: "oauth2_client_credentials"`

    - `BetaClaudeTagBundleCredentialOAuth2JWTBearerAuth object`

      The credential sends an access token that Claude Tag obtains with a signed JWT (RFC 7523).

      - `type: "oauth2_jwt_bearer"`

      - `audience: string`

        The JWT's `aud` claim.

      - `issuer: string`

        The JWT's `iss` claim.

      - `jwt_lifetime_seconds: number`

        How many seconds each JWT is valid.

        format: int32

      - `scope: string or null`

        The JWT's `scope` claim. Null when it has none.

      - `subject: string or null`

        The JWT's `sub` claim. Null when it has none.

      - `token_endpoint: string`

        The URL that exchanges the JWT for an access token.

    - `BetaClaudeTagBundleCredentialGCPIAPAuth object`

      A credential of the type `gcp_iap`, which is managed in claude.ai.

      - `type: "gcp_iap"`

  - `bundle_id: string`

    The Bundle's identifier. Starts with `capp_`.

  - `created_at: string`

    Time the credential was created.

    format: date-time

  - `display_name: string`

    The credential's name. Always set.

  - `last_used_at: string or null`

    Time the credential was last sent. Null if it has never been sent. The value can lag behind the most recent use.

    format: date-time

  - `path_prefixes: array of string or null`

    The path prefixes the credential is sent to. Empty when every path is allowed. Null when `read_only` is true.

  - `read_only: boolean`

    True when this API cannot update or delete the credential. Change it in claude.ai instead.

  - `updated_at: string`

    Time of the last change to the credential.

    format: date-time
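
The sketch below approximates how `allowed_hosts` and `path_prefixes` select requests, as described above. It is not Claude Tag's matcher: the function names are hypothetical, and it assumes lowercase hosts, wildcards that cover subdomains at any depth, and plain string prefixes for paths.

```bash
# Hypothetical helper: does host $1 match the allowed_hosts entry $2?
# Assumption: lowercase input; "*." covers subdomains at any depth.
host_matches() {
  case "$2" in
    '*.'*)
      domain=${2#??}  # drop the leading "*."
      case "$1" in ?*."$domain") return 0 ;; esac
      ;;
    "$1") return 0 ;;
  esac
  return 1
}

# Hypothetical helper: does path $1 start with one of the remaining arguments?
# Assumption: plain string prefixes. No prefixes means every path is allowed.
path_matches() {
  path=$1
  shift
  if [ "$#" -eq 0 ]; then return 0; fi
  for prefix in "$@"; do
    case "$path" in "$prefix"*) return 0 ;; esac
  done
  return 1
}

host_matches api.example.com '*.example.com' && echo covered    # prints "covered"
host_matches example.com '*.example.com' || echo 'not covered'  # prints "not covered"
path_matches /api/v1/invoices /api/v1/ && echo covered          # prints "covered"
```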

#### Errors

Any method can also return the general [HTTP errors](https://platform.claude.com/docs/en/api/errors?sdk=http).

Each code below is the value of `error.details.error_code` in the response body.

- `bundle_attachment_not_supported` (HTTP status 400)

  The Bundle has an attachment this API does not support editing, so the Bundle can be changed only in claude.ai.

- `bundle_on_call` (HTTP status 400)

  The Bundle is managed in claude.ai and cannot be changed through the API.

- `cmek_not_ruled_out` (HTTP status 400)

  The request is not supported for an organization that may use customer-managed encryption keys.

- `cmek_operation_unsupported` (HTTP status 400)

  The request is not supported for an organization that uses customer-managed encryption keys.

- `credential_auth_required` (HTTP status 400)

  The update leaves out the secret, but it lets the credential match a request that it did not match before or changes a setting in `auth`.

- `credential_host_not_allowed` (HTTP status 400)

  The request includes a host that no credential may reach.

- `credential_host_restricted` (HTTP status 400)

  The organization has a network rule that blocks requests to a host in the request or requires approval for them.

- `credential_limit_exceeded` (HTTP status 400)

  The Bundle has reached its credential limit. Only a create request returns this code.

- `credential_read_only` (HTTP status 400)

  The credential is read-only through this API. Change it in claude.ai instead.

- `api_key_scope_missing` (HTTP status 403)

  The API key lacks the scope the request needs: `read:claude_tag` for a read, `write:claude_tag` for a change.

- `claude_tag_writes_not_enabled` (HTTP status 403)

  Changes through the Claude Tag API are not enabled for the organization.

- `compliance_configuration_restricted` (HTTP status 403)

  The organization's compliance configuration does not let Claude Tag store anything new.

- `organization_level_scoped_api_key_required` (HTTP status 403)

  The request did not authenticate with a scoped API key that is bound at the organization level.

- `remote_sessions_not_enabled` (HTTP status 403)

  Remote sessions are not enabled for the organization.

- `credential_already_exists` (HTTP status 409)

  Another credential of the Bundle has the same `allowed_hosts` and `path_prefixes`.

- `credential_host_in_use` (HTTP status 409)

  `allowed_hosts` covers a host that a read-only credential of the Bundle also covers.

- `slack_channel_set_up_settings_conflict` (HTTP status 409)

  The request set up the channel, and something else then changed or removed it. No part of `settings` was stored.
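
A client can branch on `error.details.error_code` rather than on the HTTP status alone, since several codes share a status. This minimal sketch maps a few of the codes above to a next step. The function names, the hint text, and the trimmed sample body are illustrative assumptions; a JSON parser is more robust than `sed` for real responses.

```bash
# Hypothetical helper: read a response body on stdin and print its error_code.
# Assumption: the key and its value are on the same line.
error_code() {
  sed -n 's/.*"error_code": *"\([^"]*\)".*/\1/p'
}

# Hypothetical helper: suggest a next step for the code in $1.
next_step() {
  case "$1" in
    credential_auth_required) echo 'resend the update with the secret' ;;
    credential_read_only|bundle_on_call) echo 'make the change in claude.ai' ;;
    api_key_scope_missing) echo 'use a key with write:claude_tag' ;;
    *) echo "unhandled error: $1" ;;
  esac
}

# Trimmed, illustrative error body.
body='{"error": {"details": {"error_code": "credential_auth_required"}}}'
next_step "$(printf '%s\n' "$body" | error_code)"  # prints "resend the update with the secret"
```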

#### Example

```bash
curl https://api.anthropic.com/v1/organizations/claude_tag/bundles/$BUNDLE_ID/credentials/$CREDENTIAL_ID \
    -H 'Content-Type: application/json' \
    -H 'anthropic-version: 2026-10-21' \
    -H 'anthropic-beta: experimental-claude-tag-2026-10-21' \
    -H "Authorization: Bearer $ANTHROPIC_API_KEY" \
    -d '{
          "display_name": "Internal billing API"
        }'
```

##### Response (200)

```json
{
  "id": "apc_01SvpyRQK3nN6eH9uhRA7n1q",
  "allowed_hosts": [
    "api.example.com"
  ],
  "auth": {
    "headers": [
      {
        "name": "Authorization"
      }
    ],
    "type": "bearer"
  },
  "bundle_id": "capp_011CZkZjLP1cWxj5EtMmdgbq",
  "created_at": "2026-12-09T18:00:00Z",
  "display_name": "Internal billing API",
  "last_used_at": null,
  "path_prefixes": [
    "/api/v1/"
  ],
  "read_only": false,
  "type": "bundle_credential",
  "updated_at": "2026-12-09T18:00:00Z"
}
```

### Delete Bundle Credential

**DELETE** `/v1/organizations/claude_tag/bundles/{bundle_id}/credentials/{credential_id}`

Delete a credential and remove the host access that it granted. Claude Tag stops sending it within about a minute. Deleting it does not revoke the secret at the outside service. You cannot undo a deletion.
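
Because this API cannot delete a read-only credential, a script might check `read_only` first. This is a sketch under that assumption: the function names are hypothetical, and it reads the flag with a simple `grep` instead of a JSON parser.

```bash
# Hypothetical helper: call this credential's URL with the required headers.
# -f makes curl exit nonzero on an HTTP error status.
credential_request() {
  curl -fsS "https://api.anthropic.com/v1/organizations/claude_tag/bundles/$BUNDLE_ID/credentials/$CREDENTIAL_ID" \
      -H 'anthropic-version: 2026-10-21' \
      -H 'anthropic-beta: experimental-claude-tag-2026-10-21' \
      -H "Authorization: Bearer $ANTHROPIC_API_KEY" \
      "$@"
}

# Hypothetical helper: fetch the credential, then delete it unless it is read-only.
delete_credential() {
  credential=$(credential_request) || return 1
  if printf '%s\n' "$credential" | grep -Eq '"read_only": *true'; then
    echo 'read-only: manage it in claude.ai' >&2
    return 1
  fi
  credential_request -X DELETE
}

# Usage: delete_credential
```

If the secret itself should stop working, revoke it at the outside service as a separate step.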

#### Path parameters

- `bundle_id: string`

  The Bundle's identifier, starting with `capp_`.

- `credential_id: string`

  The credential's identifier, starting with `apc_`.

#### Headers

- `"anthropic-version": optional string`

  The version of the Claude API you want to use.

  Read more about [versioning and our version history](https://platform.claude.com/docs/en/api/versioning?sdk=http).

- `"anthropic-beta": optional array of AnthropicBeta`

  This endpoint is in beta: requests must send `experimental-claude-tag-2026-10-21` in this header.

  - `string`

  - `"computer-use-2024-10-22"`

  - `"computer-use-2025-01-24"`

  - `"output-128k-2025-02-19"`

  - `"mcp-client-2025-04-04"`

  - `"mcp-client-2025-11-20"`

  - `"dev-full-thinking-2025-05-14"`

  - `"interleaved-thinking-2025-05-14"`

  - `"code-execution-2025-05-22"`

  - `"context-1m-2025-08-07"`

  - `"context-management-2025-06-27"`

  - `"model-context-window-exceeded-2025-08-26"`

  - `"fast-mode-2026-02-01"`

  - `"output-300k-2026-03-24"`

  - `"user-profiles-2026-03-24"`

  - `"user-profiles-2026-08-18"`

  - `"user-profiles-2026-09-04"`

  - `"advisor-tool-2026-03-01"`

  - `"managed-agents-2026-04-01"`

  - `"dreaming-2026-04-21"`

  - `"thinking-token-count-2026-05-13"`

  - `"server-side-fallback-2026-06-01"`

  - `"server-side-fallback-2026-07-01"`

  - `"fallback-credit-2026-06-01"`

  - `"fallback-credit-2026-07-01"`

  - `"agent-memory-2026-07-22"`

  - `"mid-conversation-tool-changes-2026-07-01"`

  - `"compact-2026-01-12"`

  - `"computer-use-2025-11-24"`

  - `"mcp-tunnels-2026-06-22"`

  - `"structured-outputs-2025-11-13"`

  - `"task-budgets-2026-03-13"`

  - `"thinking-display-updates-2026-08-18"`

  - `"mid-conversation-output-config-2026-07-01"`

  - `"thinking-binding-controls-2026-08-01"`

  - `"mid-conversation-system-clear-at-2026-08-21"`

  - `"compact-2026-09-04"`

  - `"inline-tools-2026-09-15"`

  - `"mcp-client-2026-09-15"`

  - `"ce-plugins-2026-09-01"`

  - `"spend-limit-reads-2026-09-26"`

  - `"telemetry-destinations-2026-08-11"`

  - `"webhooks-2026-10-07"`

  - `"admin-user-sign-out-2026-10-08"`

  - `"message-threads-2026-08-12"`

  - `"analytics-usage-cost-2026-08-24"`

  - `"experimental-claude-tag-2026-10-21"`

  - `"admin-ip-allowlist-2026-10-22"`

  - `"ce-claude-code-managed-settings-2026-10-06"`

  - `"ce-connectors-2026-09-16"`

  - `"ce-project-tags-2026-10-09"`

  - `"efs-2026-10-01"`

  - `"google-managed-data-controls-2026-09-01"`

  - `"mcp-client-2026-11-21"`

  - `"platform-efs-attestation-2026-11-05"`

  - `"resumption-2026-10-08"`

  - `"thinking-display-titles-2026-12-01"`

  - `"user-profiles-billing-2026-10-01"`

#### Returns

- `BetaClaudeTagDeletedBundleCredential object`

  Confirms that a credential was deleted.

  - `type: "bundle_credential_deleted"`

  - `bundle_credential_id: string`

    The identifier the credential had.

#### Errors

Any method can also return the general [HTTP errors](https://platform.claude.com/docs/en/api/errors?sdk=http).

Each code below is the value of `error.details.error_code` in the response body.

- `bundle_attachment_not_supported` (HTTP status 400)

  The Bundle has an attachment this API does not support editing, so the Bundle can be changed only in claude.ai.

- `bundle_on_call` (HTTP status 400)

  The Bundle is managed in claude.ai and cannot be changed through the API.

- `credential_read_only` (HTTP status 400)

  The credential is read-only through this API. Change it in claude.ai instead.

- `api_key_scope_missing` (HTTP status 403)

  The API key lacks the scope the request needs: `read:claude_tag` for a read, `write:claude_tag` for a change.

- `claude_tag_credentials_not_enabled` (HTTP status 403)

  Bundle Credentials are not enabled for the organization. An organization owner can delete the credential in claude.ai.

- `claude_tag_writes_not_enabled` (HTTP status 403)

  Changes through the Claude Tag API are not enabled for the organization.

- `compliance_configuration_restricted` (HTTP status 403)

  The organization's compliance configuration does not let Claude Tag store anything new.

- `organization_level_scoped_api_key_required` (HTTP status 403)

  The request did not authenticate with a scoped API key that is bound at the organization level.

- `slack_channel_set_up_settings_conflict` (HTTP status 409)

  The request set up the channel, and something else then changed or removed it. No part of `settings` was stored.

#### Example

```bash
curl https://api.anthropic.com/v1/organizations/claude_tag/bundles/$BUNDLE_ID/credentials/$CREDENTIAL_ID \
    -X DELETE \
    -H 'anthropic-version: 2026-10-21' \
    -H 'anthropic-beta: experimental-claude-tag-2026-10-21' \
    -H "Authorization: Bearer $ANTHROPIC_API_KEY"
```

##### Response (200)

```json
{
  "bundle_credential_id": "bundle_credential_id",
  "type": "bundle_credential_deleted"
}
```

## Claude Tag › Bundles › Domains

### List Bundle Domains

**GET** `/v1/organizations/claude_tag/bundles/{bundle_id}/domains`

List a Bundle's Bundle Domains, the rules for the hosts that it allows or blocks, newest first by `created_at`.

#### Path parameters

- `bundle_id: string`

  The Bundle's identifier, starting with `capp_`.

#### Query parameters

- `limit: optional number`

  Number of items to return per page, between 1 and 100. Defaults to 20.

  format: int32, maximum: 100

- `page: optional string`

  Opaque cursor from a previous response's `next_page`.

#### Headers

- `"anthropic-version": optional string`

  The version of the Claude API you want to use.

  Read more about [versioning and our version history](https://platform.claude.com/docs/en/api/versioning?sdk=http).

- `"anthropic-beta": optional array of AnthropicBeta`

  This endpoint is in beta: requests must send `experimental-claude-tag-2026-10-21` in this header.

  - `string`

  - `"computer-use-2024-10-22"`

  - `"computer-use-2025-01-24"`

  - `"output-128k-2025-02-19"`

  - `"mcp-client-2025-04-04"`

  - `"mcp-client-2025-11-20"`

  - `"dev-full-thinking-2025-05-14"`

  - `"interleaved-thinking-2025-05-14"`

  - `"code-execution-2025-05-22"`

  - `"context-1m-2025-08-07"`

  - `"context-management-2025-06-27"`

  - `"model-context-window-exceeded-2025-08-26"`

  - `"fast-mode-2026-02-01"`

  - `"output-300k-2026-03-24"`

  - `"user-profiles-2026-03-24"`

  - `"user-profiles-2026-08-18"`

  - `"user-profiles-2026-09-04"`

  - `"advisor-tool-2026-03-01"`

  - `"managed-agents-2026-04-01"`

  - `"dreaming-2026-04-21"`

  - `"thinking-token-count-2026-05-13"`

  - `"server-side-fallback-2026-06-01"`

  - `"server-side-fallback-2026-07-01"`

  - `"fallback-credit-2026-06-01"`

  - `"fallback-credit-2026-07-01"`

  - `"agent-memory-2026-07-22"`

  - `"mid-conversation-tool-changes-2026-07-01"`

  - `"compact-2026-01-12"`

  - `"computer-use-2025-11-24"`

  - `"mcp-tunnels-2026-06-22"`

  - `"structured-outputs-2025-11-13"`

  - `"task-budgets-2026-03-13"`

  - `"thinking-display-updates-2026-08-18"`

  - `"mid-conversation-output-config-2026-07-01"`

  - `"thinking-binding-controls-2026-08-01"`

  - `"mid-conversation-system-clear-at-2026-08-21"`

  - `"compact-2026-09-04"`

  - `"inline-tools-2026-09-15"`

  - `"mcp-client-2026-09-15"`

  - `"ce-plugins-2026-09-01"`

  - `"spend-limit-reads-2026-09-26"`

  - `"telemetry-destinations-2026-08-11"`

  - `"webhooks-2026-10-07"`

  - `"admin-user-sign-out-2026-10-08"`

  - `"message-threads-2026-08-12"`

  - `"analytics-usage-cost-2026-08-24"`

  - `"experimental-claude-tag-2026-10-21"`

  - `"admin-ip-allowlist-2026-10-22"`

  - `"ce-claude-code-managed-settings-2026-10-06"`

  - `"ce-connectors-2026-09-16"`

  - `"ce-project-tags-2026-10-09"`

  - `"efs-2026-10-01"`

  - `"google-managed-data-controls-2026-09-01"`

  - `"mcp-client-2026-11-21"`

  - `"platform-efs-attestation-2026-11-05"`

  - `"resumption-2026-10-08"`

  - `"thinking-display-titles-2026-12-01"`

  - `"user-profiles-billing-2026-10-01"`

#### Returns

- `data: array of BetaClaudeTagBundleDomain`

  Bundle Domains on this page, newest first.

  - `type: "bundle_domain"`

  - `id: string`

    The Bundle Domain's identifier. Starts with `apr_`.

  - `action: BetaClaudeTagBundleDomainAction`

    What happens to the requests that `match` covers.

    - `BetaClaudeTagBundleDomainAllow object`

      Let the requests through.

      - `type: "allow"`

    - `BetaClaudeTagBundleDomainBlock object`

      Refuse the requests.

      - `type: "block"`

  - `bundle_id: string`

    The Bundle's identifier. Starts with `capp_`.

  - `created_at: string`

    Time the Bundle Domain was created.

    format: date-time

  - `match: BetaClaudeTagBundleDomainMatch`

    The requests that the Bundle Domain covers.

    - `condition: string or null`

      A CEL expression that the requests must also satisfy. Null when there is none. This API cannot set it.

    - `hosts: array of string`

      The hosts. An entry is a hostname, or `*.` followed by a domain, which covers the hosts under that domain and not the domain itself. `["*"]` covers every host. Never empty.

    - `methods: array of BetaClaudeTagBundleDomainMethod or null`

      The HTTP methods. Null for every method.

      - `"GET"`

      - `"HEAD"`

      - `"POST"`

      - `"PUT"`

      - `"PATCH"`

      - `"DELETE"`

      - `"OPTIONS"`

    - `path_patterns: array of string or null`

      RE2 regular expressions for the paths. Null for every path.

    - `ports: array of number or null`

      The ports. Null for every port.

  - `read_only: boolean`

    True when this API cannot update or delete the Bundle Domain.

  - `updated_at: string`

    Time of the last change to the Bundle Domain.

    format: date-time

- `next_page: string or null`

  Cursor for the next page. Null on the last page.
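
To read every page, pass each `next_page` value back as the `page` query parameter until it is null. A minimal sketch follows. The function names are hypothetical, and it assumes the cursor contains no JSON escapes, so `sed` can extract it.

```bash
# Hypothetical helper: fetch one page. $1 is the cursor, empty for the first page.
# -G sends the data as query parameters; the opaque cursor is URL-encoded.
fetch_page() {
  curl -fsS -G "https://api.anthropic.com/v1/organizations/claude_tag/bundles/$BUNDLE_ID/domains" \
      -H 'anthropic-version: 2026-10-21' \
      -H 'anthropic-beta: experimental-claude-tag-2026-10-21' \
      -H "Authorization: Bearer $ANTHROPIC_API_KEY" \
      --data-urlencode 'limit=100' \
      ${1:+--data-urlencode "page=$1"}
}

# Hypothetical helper: print the id of every Bundle Domain, one per line.
list_domain_ids() {
  page=
  while :; do
    body=$(fetch_page "$page") || return 1
    printf '%s\n' "$body" | grep -o '"id": *"apr_[^"]*"' | sed 's/.*"\(apr_[^"]*\)"/\1/'
    # Assumption: no JSON escapes in the cursor. A null cursor yields "".
    page=$(printf '%s\n' "$body" | sed -n 's/.*"next_page": *"\([^"]*\)".*/\1/p')
    [ -n "$page" ] || break
  done
}

# Usage: list_domain_ids
```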

#### Errors

Any method can also return the general [HTTP errors](https://platform.claude.com/docs/en/api/errors?sdk=http).

Each code below is the value of `error.details.error_code` in the response body.

- `api_key_scope_missing` (HTTP status 403)

  The API key lacks the scope the request needs: `read:claude_tag` for a read, `write:claude_tag` for a change.

- `claude_tag_writes_not_enabled` (HTTP status 403)

  Changes through the Claude Tag API are not enabled for the organization.

- `compliance_configuration_restricted` (HTTP status 403)

  The organization's compliance configuration does not let Claude Tag store anything new.

- `organization_level_scoped_api_key_required` (HTTP status 403)

  The request did not authenticate with a scoped API key that is bound at the organization level.

#### Example

```bash
curl https://api.anthropic.com/v1/organizations/claude_tag/bundles/$BUNDLE_ID/domains \
    -H 'anthropic-version: 2026-10-21' \
    -H 'anthropic-beta: experimental-claude-tag-2026-10-21' \
    -H "Authorization: Bearer $ANTHROPIC_API_KEY"
```

##### Response (200)

```json
{
  "data": [
    {
      "id": "apr_01SvpyRQK3nN6eH9uhRA7n1q",
      "action": {
        "type": "allow"
      },
      "bundle_id": "capp_011CZkZjLP1cWxj5EtMmdgbq",
      "created_at": "2026-12-01T17:00:00Z",
      "match": {
        "condition": null,
        "hosts": [
          "example.com"
        ],
        "methods": [
          "GET",
          "HEAD",
          "OPTIONS"
        ],
        "path_patterns": [
          "^/docs(/|$)"
        ],
        "ports": [
          443
        ]
      },
      "read_only": false,
      "type": "bundle_domain",
      "updated_at": "2026-12-01T17:00:00Z"
    }
  ],
  "next_page": "next_page"
}
```

### Create Bundle Domain

**POST** `/v1/organizations/claude_tag/bundles/{bundle_id}/domains`

Allow or block requests in the sessions that can use a Bundle. In an Anthropic-hosted environment, the rule does not apply to Claude's fetch tool or to API requests and Git operations on GitHub. A Bundle attached closer to the channel can override a block. By default, allowing a named host covers only `GET`, `HEAD`, and `OPTIONS`, and it stops other methods that only the environment allowed. You can retry the request after a timeout or a 5xx response: the retry returns 409 if the Bundle Domain was already stored.
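
The retry rule can be sketched as a loop that resends on a timeout or a 5xx and treats 409 as "already stored". The function name, the three attempts, the 30-second limit, and the backoff are assumptions, not API requirements.

```bash
# Hypothetical helper: create a Bundle Domain from the JSON body in $1.
# Assumption: 3 attempts, a 30-second limit, and a linear backoff.
create_domain() {
  for attempt in 1 2 3; do
    code=$(curl -sS -o /dev/null -w '%{http_code}' --max-time 30 \
        "https://api.anthropic.com/v1/organizations/claude_tag/bundles/$BUNDLE_ID/domains" \
        -H 'Content-Type: application/json' \
        -H 'anthropic-version: 2026-10-21' \
        -H 'anthropic-beta: experimental-claude-tag-2026-10-21' \
        -H "Authorization: Bearer $ANTHROPIC_API_KEY" \
        -d "$1") || true
    case "$code" in
      200) echo created; return 0 ;;
      409) echo 'already stored'; return 0 ;;
      000|5??) sleep "$attempt" ;;  # curl reports 000 when it got no response
      *) echo "failed: HTTP $code" >&2; return 1 ;;
    esac
  done
  return 1
}

# Usage: create_domain '{"action": {"type": "allow"}, "match": {"hosts": ["example.com"]}}'
```

Treating 409 as success fits here because `domain_already_exists` means a Bundle Domain with the same `match` and `action` is in place.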

#### Path parameters

- `bundle_id: string`

  The Bundle's identifier, starting with `capp_`.

#### Headers

- `"anthropic-version": optional string`

  The version of the Claude API you want to use.

  Read more about [versioning and our version history](https://platform.claude.com/docs/en/api/versioning?sdk=http).

- `"anthropic-beta": optional array of AnthropicBeta`

  This endpoint is in beta: requests must send `experimental-claude-tag-2026-10-21` in this header.

  - `string`

  - `"computer-use-2024-10-22"`

  - `"computer-use-2025-01-24"`

  - `"output-128k-2025-02-19"`

  - `"mcp-client-2025-04-04"`

  - `"mcp-client-2025-11-20"`

  - `"dev-full-thinking-2025-05-14"`

  - `"interleaved-thinking-2025-05-14"`

  - `"code-execution-2025-05-22"`

  - `"context-1m-2025-08-07"`

  - `"context-management-2025-06-27"`

  - `"model-context-window-exceeded-2025-08-26"`

  - `"fast-mode-2026-02-01"`

  - `"output-300k-2026-03-24"`

  - `"user-profiles-2026-03-24"`

  - `"user-profiles-2026-08-18"`

  - `"user-profiles-2026-09-04"`

  - `"advisor-tool-2026-03-01"`

  - `"managed-agents-2026-04-01"`

  - `"dreaming-2026-04-21"`

  - `"thinking-token-count-2026-05-13"`

  - `"server-side-fallback-2026-06-01"`

  - `"server-side-fallback-2026-07-01"`

  - `"fallback-credit-2026-06-01"`

  - `"fallback-credit-2026-07-01"`

  - `"agent-memory-2026-07-22"`

  - `"mid-conversation-tool-changes-2026-07-01"`

  - `"compact-2026-01-12"`

  - `"computer-use-2025-11-24"`

  - `"mcp-tunnels-2026-06-22"`

  - `"structured-outputs-2025-11-13"`

  - `"task-budgets-2026-03-13"`

  - `"thinking-display-updates-2026-08-18"`

  - `"mid-conversation-output-config-2026-07-01"`

  - `"thinking-binding-controls-2026-08-01"`

  - `"mid-conversation-system-clear-at-2026-08-21"`

  - `"compact-2026-09-04"`

  - `"inline-tools-2026-09-15"`

  - `"mcp-client-2026-09-15"`

  - `"ce-plugins-2026-09-01"`

  - `"spend-limit-reads-2026-09-26"`

  - `"telemetry-destinations-2026-08-11"`

  - `"webhooks-2026-10-07"`

  - `"admin-user-sign-out-2026-10-08"`

  - `"message-threads-2026-08-12"`

  - `"analytics-usage-cost-2026-08-24"`

  - `"experimental-claude-tag-2026-10-21"`

  - `"admin-ip-allowlist-2026-10-22"`

  - `"ce-claude-code-managed-settings-2026-10-06"`

  - `"ce-connectors-2026-09-16"`

  - `"ce-project-tags-2026-10-09"`

  - `"efs-2026-10-01"`

  - `"google-managed-data-controls-2026-09-01"`

  - `"mcp-client-2026-11-21"`

  - `"platform-efs-attestation-2026-11-05"`

  - `"resumption-2026-10-08"`

  - `"thinking-display-titles-2026-12-01"`

  - `"user-profiles-billing-2026-10-01"`

#### Body parameters

- `action: BetaClaudeTagBundleDomainAction`

  What happens to the requests that `match` covers.

  - `BetaClaudeTagBundleDomainAllow object`

    Let the requests through.

    - `type: "allow"`

  - `BetaClaudeTagBundleDomainBlock object`

    Refuse the requests.

    - `type: "block"`

- `match: BetaClaudeTagBundleDomainMatchParam`

  The requests to cover.

  - `hosts: array of string`

    The hosts. An entry is a hostname, or `*.` followed by a domain. `*.example.com` does not cover `example.com` itself. To allow every host, send `["*"]`. You cannot use `*` in a block or with other hosts.

  - `methods: optional array of BetaClaudeTagBundleDomainMethod or null`

    The HTTP methods. Null covers every method, including `POST` and `DELETE`. Defaults to `GET`, `HEAD`, and `OPTIONS` for an allow and to every method for a block.

    - `"GET"`

    - `"HEAD"`

    - `"POST"`

    - `"PUT"`

    - `"PATCH"`

    - `"DELETE"`

    - `"OPTIONS"`

  - `path_patterns: optional array of string or null`

    RE2 regular expressions for the paths. A pattern can match anywhere in the path. Null, the default, covers every path.

  - `ports: optional array of number or null`

    The port numbers. Defaults to `[443]` for an allow and to null (every port) for a block. An allow cannot use null.
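
As a sketch of these fields, the body below lists a domain together with its wildcard, adds `POST` to the default methods, and anchors its path pattern. The check uses `grep -E` as a stand-in for RE2, assuming the two agree on these simple patterns. The function names and sample paths are hypothetical.

```bash
# Hypothetical helper: print an allow rule that also covers POST.
# The wildcard does not cover example.com itself, so both are listed.
allow_docs_body() {
  cat <<'EOF'
{
  "action": {"type": "allow"},
  "match": {
    "hosts": ["example.com", "*.example.com"],
    "methods": ["GET", "HEAD", "OPTIONS", "POST"],
    "path_patterns": ["^/docs(/|$)"],
    "ports": [443]
  }
}
EOF
}

# Hypothetical helper: does pattern $1 match path $2?
# Assumption: POSIX ERE stands in for RE2 on these patterns.
pattern_matches() {
  printf '%s\n' "$2" | grep -Eq -e "$1"
}

pattern_matches '/docs' /private/docs-old && echo match               # prints "match"
pattern_matches '^/docs(/|$)' /private/docs-old || echo 'no match'    # prints "no match"
```

Because a pattern can match anywhere in the path, the unanchored `/docs` covers more paths than `^/docs(/|$)` does.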

#### Returns

- `BetaClaudeTagBundleDomain object`

  A network rule of a Bundle. It allows or blocks requests in the sessions that can use the Bundle.

  - `type: "bundle_domain"`

  - `id: string`

    The Bundle Domain's identifier. Starts with `apr_`.

  - `action: BetaClaudeTagBundleDomainAction`

    What happens to the requests that `match` covers.

    - `BetaClaudeTagBundleDomainAllow object`

      Let the requests through.

      - `type: "allow"`

    - `BetaClaudeTagBundleDomainBlock object`

      Refuse the requests.

      - `type: "block"`

  - `bundle_id: string`

    The Bundle's identifier. Starts with `capp_`.

  - `created_at: string`

    Time the Bundle Domain was created.

    format: date-time

  - `match: BetaClaudeTagBundleDomainMatch`

    The requests that the Bundle Domain covers.

    - `condition: string or null`

      A CEL expression that the requests must also satisfy. Null when there is none. This API cannot set it.

    - `hosts: array of string`

      The hosts. An entry is a hostname, or `*.` followed by a domain, which covers the hosts under that domain and not the domain itself. `["*"]` covers every host. Never empty.

    - `methods: array of BetaClaudeTagBundleDomainMethod or null`

      The HTTP methods. Null for every method.

      - `"GET"`

      - `"HEAD"`

      - `"POST"`

      - `"PUT"`

      - `"PATCH"`

      - `"DELETE"`

      - `"OPTIONS"`

    - `path_patterns: array of string or null`

      RE2 regular expressions for the paths. Null for every path.

    - `ports: array of number or null`

      The ports. Null for every port.

  - `read_only: boolean`

    True when this API cannot update or delete the Bundle Domain.

  - `updated_at: string`

    Time of the last change to the Bundle Domain.

    format: date-time

#### Errors

Any method can also return the general [HTTP errors](https://platform.claude.com/docs/en/api/errors?sdk=http).

Each code below is the value of `error.details.error_code` in the response body.

- `bundle_attachment_not_supported` (HTTP status 400)

  The Bundle has an attachment this API does not support editing, so the Bundle can be changed only in claude.ai.

- `bundle_on_call` (HTTP status 400)

  The Bundle is managed in claude.ai and cannot be changed through the API.

- `cmek_not_ruled_out` (HTTP status 400)

  The request is not supported for an organization that may use customer-managed encryption keys.

- `cmek_operation_unsupported` (HTTP status 400)

  The request is not supported for an organization that uses customer-managed encryption keys.

- `credential_host_restricted` (HTTP status 400)

  The organization has a network rule that blocks, or requires approval for, requests to a host named in this request.

- `domain_limit_exceeded` (HTTP status 400)

  The Bundle already holds the maximum number of Bundle Domains. Only a create request returns this.

- `api_key_scope_missing` (HTTP status 403)

  The API key lacks the scope the request needs: `read:claude_tag` for a read, `write:claude_tag` for a change.

- `claude_tag_writes_not_enabled` (HTTP status 403)

  Changes through the Claude Tag API are not enabled for the organization.

- `compliance_configuration_restricted` (HTTP status 403)

  The organization's compliance configuration does not let Claude Tag store anything new.

- `organization_level_scoped_api_key_required` (HTTP status 403)

  The credential is not a scoped API key that is bound at the organization level.

- `remote_sessions_not_enabled` (HTTP status 403)

  Remote sessions are not enabled for the organization.

- `domain_already_exists` (HTTP status 409)

  Another Bundle Domain in the same Bundle has the same `match` and `action`.
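
Several codes share an HTTP status, so a client usually branches on `error_code` rather than on the status alone. The sketch below shows one way to do that. The helpers `error_code` and `next_step`, the labels they print, and the trimmed sample body are assumptions for illustration, and the `sed` expression is a simple stand-in for a JSON parser.

```bash
# Hypothetical helper: reads a response body on stdin and prints the first
# "error_code" value. Assumes the key and its value are on the same line.
error_code() {
  sed -n 's/.*"error_code"[[:space:]]*:[[:space:]]*"\([a-z_]*\)".*/\1/p' | head -n 1
}

# Hypothetical helper: maps a code to an illustrative follow-up label.
next_step() {
  case "$1" in
    domain_already_exists)
      echo 'skip' ;;                # an equivalent rule is already in the Bundle
    api_key_scope_missing|organization_level_scoped_api_key_required)
      echo 'fix-credential' ;;
    bundle_attachment_not_supported|bundle_on_call)
      echo 'use-claude-ai' ;;       # the Bundle is changed in claude.ai instead
    '')
      echo 'general-http-error' ;;  # no error_code found in the body
    *)
      echo 'fail' ;;
  esac
}

# Assumed sample body, trimmed to the documented error.details.error_code path.
body='{"error":{"details":{"error_code":"domain_already_exists"}}}'
next_step "$(printf '%s\n' "$body" | error_code)"
# skip
```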

#### Example

```bash
curl "https://api.anthropic.com/v1/organizations/claude_tag/bundles/$BUNDLE_ID/domains" \
    -H 'Content-Type: application/json' \
    -H 'anthropic-version: 2026-10-21' \
    -H 'anthropic-beta: experimental-claude-tag-2026-10-21' \
    -H "Authorization: Bearer $ANTHROPIC_API_KEY" \
    -d '{
          "action": {
            "type": "allow"
          },
          "match": {
            "hosts": [
              "example.com"
            ],
            "methods": [
              "GET",
              "HEAD",
              "OPTIONS"
            ],
            "path_patterns": [
              "^/docs(/|$)"
            ],
            "ports": [
              443
            ]
          }
        }'
```

##### Response (200)

```json
{
  "id": "apr_01SvpyRQK3nN6eH9uhRA7n1q",
  "action": {
    "type": "allow"
  },
  "bundle_id": "capp_011CZkZjLP1cWxj5EtMmdgbq",
  "created_at": "2026-12-01T17:00:00Z",
  "match": {
    "condition": null,
    "hosts": [
      "example.com"
    ],
    "methods": [
      "GET",
      "HEAD",
      "OPTIONS"
    ],
    "path_patterns": [
      "^/docs(/|$)"
    ],
    "ports": [
      443
    ]
  },
  "read_only": false,
  "type": "bundle_domain",
  "updated_at": "2026-12-01T17:00:00Z"
}
```

### Get Bundle Domain

**GET** `/v1/organizations/claude_tag/bundles/{bundle_id}/domains/{domain_id}`

Get one Bundle Domain.

#### Path parameters

- `bundle_id: string`

  The Bundle's identifier, starting with `capp_`.

- `domain_id: string`

  The Bundle Domain's identifier, starting with `apr_`.

#### Headers

- `"anthropic-version": optional string`

  The version of the Claude API you want to use.

  Read more about versioning and our version history [here](https://platform.claude.com/docs/en/api/versioning?sdk=http).

- `"anthropic-beta": optional array of AnthropicBeta`

  This endpoint is in beta: requests must send `experimental-claude-tag-2026-10-21` in this header.

  - `string`

  - `"computer-use-2024-10-22"`

  - `"computer-use-2025-01-24"`

  - `"output-128k-2025-02-19"`

  - `"mcp-client-2025-04-04"`

  - `"mcp-client-2025-11-20"`

  - `"dev-full-thinking-2025-05-14"`

  - `"interleaved-thinking-2025-05-14"`

  - `"code-execution-2025-05-22"`

  - `"context-1m-2025-08-07"`

  - `"context-management-2025-06-27"`

  - `"model-context-window-exceeded-2025-08-26"`

  - `"fast-mode-2026-02-01"`

  - `"output-300k-2026-03-24"`

  - `"user-profiles-2026-03-24"`

  - `"user-profiles-2026-08-18"`

  - `"user-profiles-2026-09-04"`

  - `"advisor-tool-2026-03-01"`

  - `"managed-agents-2026-04-01"`

  - `"dreaming-2026-04-21"`

  - `"thinking-token-count-2026-05-13"`

  - `"server-side-fallback-2026-06-01"`

  - `"server-side-fallback-2026-07-01"`

  - `"fallback-credit-2026-06-01"`

  - `"fallback-credit-2026-07-01"`

  - `"agent-memory-2026-07-22"`

  - `"mid-conversation-tool-changes-2026-07-01"`

  - `"compact-2026-01-12"`

  - `"computer-use-2025-11-24"`

  - `"mcp-tunnels-2026-06-22"`

  - `"structured-outputs-2025-11-13"`

  - `"task-budgets-2026-03-13"`

  - `"thinking-display-updates-2026-08-18"`

  - `"mid-conversation-output-config-2026-07-01"`

  - `"thinking-binding-controls-2026-08-01"`

  - `"mid-conversation-system-clear-at-2026-08-21"`

  - `"compact-2026-09-04"`

  - `"inline-tools-2026-09-15"`

  - `"mcp-client-2026-09-15"`

  - `"ce-plugins-2026-09-01"`

  - `"spend-limit-reads-2026-09-26"`

  - `"telemetry-destinations-2026-08-11"`

  - `"webhooks-2026-10-07"`

  - `"admin-user-sign-out-2026-10-08"`

  - `"message-threads-2026-08-12"`

  - `"analytics-usage-cost-2026-08-24"`

  - `"experimental-claude-tag-2026-10-21"`

  - `"admin-ip-allowlist-2026-10-22"`

  - `"ce-claude-code-managed-settings-2026-10-06"`

  - `"ce-connectors-2026-09-16"`

  - `"ce-project-tags-2026-10-09"`

  - `"efs-2026-10-01"`

  - `"google-managed-data-controls-2026-09-01"`

  - `"mcp-client-2026-11-21"`

  - `"platform-efs-attestation-2026-11-05"`

  - `"resumption-2026-10-08"`

  - `"thinking-display-titles-2026-12-01"`

  - `"user-profiles-billing-2026-10-01"`

#### Returns

- `BetaClaudeTagBundleDomain object`

  A network rule of a Bundle. It allows or blocks requests in the sessions that can use the Bundle.

  - `type: "bundle_domain"`

  - `id: string`

    The Bundle Domain's identifier. Starts with `apr_`.

  - `action: BetaClaudeTagBundleDomainAction`

    What happens to the requests that `match` covers.

    - `BetaClaudeTagBundleDomainAllow object`

      Let the requests through.

      - `type: "allow"`

    - `BetaClaudeTagBundleDomainBlock object`

      Refuse the requests.

      - `type: "block"`

  - `bundle_id: string`

    The Bundle's identifier. Starts with `capp_`.

  - `created_at: string`

    Time the Bundle Domain was created.

    format: date-time

  - `match: BetaClaudeTagBundleDomainMatch`

    The requests the Bundle Domain covers.

    - `condition: string or null`

      A CEL expression that covered requests must also satisfy. Null when there is none. This API cannot set it.

    - `hosts: array of string`

      The hosts covered. Each entry is either a hostname or `*.` followed by a domain, which covers the hosts under that domain but not the domain itself. `["*"]` covers every host. Never empty.

    - `methods: array of BetaClaudeTagBundleDomainMethod or null`

      The HTTP methods covered. Null covers every method.

      - `"GET"`

      - `"HEAD"`

      - `"POST"`

      - `"PUT"`

      - `"PATCH"`

      - `"DELETE"`

      - `"OPTIONS"`

    - `path_patterns: array of string or null`

      RE2 regular expressions for the paths covered. Null covers every path.

    - `ports: array of number or null`

      The ports covered. Null covers every port.

  - `read_only: boolean`

    True when this API cannot update or delete the Bundle Domain.

  - `updated_at: string`

    Time of the last change to the Bundle Domain.

    format: date-time
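
In `methods` and `ports`, null means "everything" rather than "nothing", which is easy to misread when inspecting a returned object. A minimal sketch of that reading follows. The helper `list_covers` is hypothetical, and each JSON array is represented as a space-separated string.

```bash
# Hypothetical helper: returns 0 when the list covers the value.
# The list is either the word "null" or space-separated items.
list_covers() {
  local list="$1" value="$2" item
  if [ "$list" = 'null' ]; then
    return 0  # null covers every value
  fi
  for item in $list; do  # unquoted on purpose, to split on spaces
    if [ "$item" = "$value" ]; then
      return 0
    fi
  done
  return 1
}

methods='GET HEAD OPTIONS'
ports='null'

if list_covers "$methods" 'GET'; then
  echo 'methods covers GET'
fi
# methods covers GET

if list_covers "$ports" '8443'; then
  echo 'ports covers 8443'
fi
# ports covers 8443
```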

#### Errors

Any method can also return the general [HTTP errors](https://platform.claude.com/docs/en/api/errors?sdk=http).

Each code below is the value of `error.details.error_code` in the response body.

- `api_key_scope_missing` (HTTP status 403)

  The API key lacks the scope the request needs: `read:claude_tag` for a read, `write:claude_tag` for a change.

- `claude_tag_writes_not_enabled` (HTTP status 403)

  Changes through the Claude Tag API are not enabled for the organization.

- `compliance_configuration_restricted` (HTTP status 403)

  The organization's compliance configuration does not let Claude Tag store anything new.

- `organization_level_scoped_api_key_required` (HTTP status 403)

  The credential is not a scoped API key that is bound at the organization level.

#### Example

```bash
curl "https://api.anthropic.com/v1/organizations/claude_tag/bundles/$BUNDLE_ID/domains/$DOMAIN_ID" \
    -H 'anthropic-version: 2026-10-21' \
    -H 'anthropic-beta: experimental-claude-tag-2026-10-21' \
    -H "Authorization: Bearer $ANTHROPIC_API_KEY"
```

##### Response (200)

```json
{
  "id": "apr_01SvpyRQK3nN6eH9uhRA7n1q",
  "action": {
    "type": "allow"
  },
  "bundle_id": "capp_011CZkZjLP1cWxj5EtMmdgbq",
  "created_at": "2026-12-01T17:00:00Z",
  "match": {
    "condition": null,
    "hosts": [
      "example.com"
    ],
    "methods": [
      "GET",
      "HEAD",
      "OPTIONS"
    ],
    "path_patterns": [
      "^/docs(/|$)"
    ],
    "ports": [
      443
    ]
  },
  "read_only": false,
  "type": "bundle_domain",
  "updated_at": "2026-12-01T17:00:00Z"
}
```

### Update Bundle Domain

**POST** `/v1/organizations/claude_tag/bundles/{bundle_id}/domains/{domain_id}`

Change a Bundle Domain. It keeps its identifier. Any field left out is unchanged, including fields inside `match`. A request that changes `action` must also send `ports`, `methods`, and `path_patterns`.
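
As a sketch of that rule, the request below switches a Bundle Domain to `block` and sends the three required fields inside `match`, leaving `hosts` out so it stays unchanged. The functions `block_body` and `switch_to_block` are hypothetical, and the example assumes that an explicit null counts as sending a field.

```bash
# Hypothetical helper: prints a body that changes `action` to block.
# Assumption: explicit nulls satisfy the requirement to send these fields.
block_body() {
  cat <<'JSON'
{
  "action": {"type": "block"},
  "match": {
    "methods": null,
    "path_patterns": null,
    "ports": null
  }
}
JSON
}

# Hypothetical helper: posts the update. Arguments: bundle ID, domain ID.
switch_to_block() {
  curl "https://api.anthropic.com/v1/organizations/claude_tag/bundles/$1/domains/$2" \
      -H 'Content-Type: application/json' \
      -H 'anthropic-version: 2026-10-21' \
      -H 'anthropic-beta: experimental-claude-tag-2026-10-21' \
      -H "Authorization: Bearer $ANTHROPIC_API_KEY" \
      -d "$(block_body)"
}

# Print the body without sending it.
block_body
```

Call it as `switch_to_block "$BUNDLE_ID" "$DOMAIN_ID"`. Switching to `allow` instead needs a list in `ports`, since `ports` cannot be null for an allow.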

#### Path parameters

- `bundle_id: string`

  The Bundle's identifier, starting with `capp_`.

- `domain_id: string`

  The Bundle Domain's identifier, starting with `apr_`.

#### Headers

- `"anthropic-version": optional string`

  The version of the Claude API you want to use.

  Read more about versioning and our version history [here](https://platform.claude.com/docs/en/api/versioning?sdk=http).

- `"anthropic-beta": optional array of AnthropicBeta`

  This endpoint is in beta: requests must send `experimental-claude-tag-2026-10-21` in this header.

  - `string`

  - `"computer-use-2024-10-22"`

  - `"computer-use-2025-01-24"`

  - `"output-128k-2025-02-19"`

  - `"mcp-client-2025-04-04"`

  - `"mcp-client-2025-11-20"`

  - `"dev-full-thinking-2025-05-14"`

  - `"interleaved-thinking-2025-05-14"`

  - `"code-execution-2025-05-22"`

  - `"context-1m-2025-08-07"`

  - `"context-management-2025-06-27"`

  - `"model-context-window-exceeded-2025-08-26"`

  - `"fast-mode-2026-02-01"`

  - `"output-300k-2026-03-24"`

  - `"user-profiles-2026-03-24"`

  - `"user-profiles-2026-08-18"`

  - `"user-profiles-2026-09-04"`

  - `"advisor-tool-2026-03-01"`

  - `"managed-agents-2026-04-01"`

  - `"dreaming-2026-04-21"`

  - `"thinking-token-count-2026-05-13"`

  - `"server-side-fallback-2026-06-01"`

  - `"server-side-fallback-2026-07-01"`

  - `"fallback-credit-2026-06-01"`

  - `"fallback-credit-2026-07-01"`

  - `"agent-memory-2026-07-22"`

  - `"mid-conversation-tool-changes-2026-07-01"`

  - `"compact-2026-01-12"`

  - `"computer-use-2025-11-24"`

  - `"mcp-tunnels-2026-06-22"`

  - `"structured-outputs-2025-11-13"`

  - `"task-budgets-2026-03-13"`

  - `"thinking-display-updates-2026-08-18"`

  - `"mid-conversation-output-config-2026-07-01"`

  - `"thinking-binding-controls-2026-08-01"`

  - `"mid-conversation-system-clear-at-2026-08-21"`

  - `"compact-2026-09-04"`

  - `"inline-tools-2026-09-15"`

  - `"mcp-client-2026-09-15"`

  - `"ce-plugins-2026-09-01"`

  - `"spend-limit-reads-2026-09-26"`

  - `"telemetry-destinations-2026-08-11"`

  - `"webhooks-2026-10-07"`

  - `"admin-user-sign-out-2026-10-08"`

  - `"message-threads-2026-08-12"`

  - `"analytics-usage-cost-2026-08-24"`

  - `"experimental-claude-tag-2026-10-21"`

  - `"admin-ip-allowlist-2026-10-22"`

  - `"ce-claude-code-managed-settings-2026-10-06"`

  - `"ce-connectors-2026-09-16"`

  - `"ce-project-tags-2026-10-09"`

  - `"efs-2026-10-01"`

  - `"google-managed-data-controls-2026-09-01"`

  - `"mcp-client-2026-11-21"`

  - `"platform-efs-attestation-2026-11-05"`

  - `"resumption-2026-10-08"`

  - `"thinking-display-titles-2026-12-01"`

  - `"user-profiles-billing-2026-10-01"`

#### Body parameters

- `action: optional BetaClaudeTagBundleDomainAction`

  What happens to the requests that `match` covers.

  - `BetaClaudeTagBundleDomainAllow object`

    Let the requests through.

    - `type: "allow"`

  - `BetaClaudeTagBundleDomainBlock object`

    Refuse the requests.

    - `type: "block"`

- `match: optional BetaClaudeTagBundleDomainMatchUpdate`

  The requests to cover.

  - `hosts: optional array of string`

    The full list of hosts, replacing the current list. Each entry is either a hostname or `*.` followed by a domain. `*.example.com` does not cover `example.com` itself. To allow every host, send `["*"]`. You cannot use `*` in a block or alongside other hosts.

  - `methods: optional array of BetaClaudeTagBundleDomainMethod or null`

    The full list of HTTP methods, replacing the current list. Null covers every method, including `POST` and `DELETE`.

    - `"GET"`

    - `"HEAD"`

    - `"POST"`

    - `"PUT"`

    - `"PATCH"`

    - `"DELETE"`

    - `"OPTIONS"`

  - `path_patterns: optional array of string or null`

    The full list of RE2 regular expressions for the paths, replacing the current list. A pattern can match anywhere in the path. Null covers every path.

  - `ports: optional array of number or null`

    The full list of port numbers, replacing the current list. Null covers every port and cannot be used for an allow.
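
The constraints on `hosts` and `ports` depend on the action, so a pre-flight check can catch an invalid combination early. This is a minimal sketch under stated assumptions: `check_match` and its messages are hypothetical, it covers only the three constraints listed above, and the API may enforce others.

```bash
# Hypothetical pre-flight check. Arguments: action, ports ("null" or a list),
# then one argument per host. Prints "ok" or the first problem found.
check_match() {
  local action="$1" ports="$2" entry
  shift 2
  if [ "$action" = 'allow' ] && [ "$ports" = 'null' ]; then
    echo 'ports cannot be null for an allow'
    return 1
  fi
  for entry in "$@"; do
    if [ "$entry" = '*' ] && [ "$action" = 'block' ]; then
      echo '* cannot be used in a block'
      return 1
    fi
    if [ "$entry" = '*' ] && [ "$#" -gt 1 ]; then
      echo '* cannot be used with other hosts'
      return 1
    fi
  done
  echo 'ok'
}

check_match allow '443' 'example.com' '*.example.com'
# ok
```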

#### Returns

- `BetaClaudeTagBundleDomain object`

  A network rule of a Bundle. It allows or blocks requests in the sessions that can use the Bundle.

  - `type: "bundle_domain"`

  - `id: string`

    The Bundle Domain's identifier. Starts with `apr_`.

  - `action: BetaClaudeTagBundleDomainAction`

    What happens to the requests that `match` covers.

    - `BetaClaudeTagBundleDomainAllow object`

      Let the requests through.

      - `type: "allow"`

    - `BetaClaudeTagBundleDomainBlock object`

      Refuse the requests.

      - `type: "block"`

  - `bundle_id: string`

    The Bundle's identifier. Starts with `capp_`.

  - `created_at: string`

    Time the Bundle Domain was created.

    format: date-time

  - `match: BetaClaudeTagBundleDomainMatch`

    The requests the Bundle Domain covers.

    - `condition: string or null`

      A CEL expression that covered requests must also satisfy. Null when there is none. This API cannot set it.

    - `hosts: array of string`

      The hosts covered. Each entry is either a hostname or `*.` followed by a domain, which covers the hosts under that domain but not the domain itself. `["*"]` covers every host. Never empty.

    - `methods: array of BetaClaudeTagBundleDomainMethod or null`

      The HTTP methods covered. Null covers every method.

      - `"GET"`

      - `"HEAD"`

      - `"POST"`

      - `"PUT"`

      - `"PATCH"`

      - `"DELETE"`

      - `"OPTIONS"`

    - `path_patterns: array of string or null`

      RE2 regular expressions for the paths covered. Null covers every path.

    - `ports: array of number or null`

      The ports covered. Null covers every port.

  - `read_only: boolean`

    True when this API cannot update or delete the Bundle Domain.

  - `updated_at: string`

    Time of the last change to the Bundle Domain.

    format: date-time

#### Errors

Any method can also return the general [HTTP errors](https://platform.claude.com/docs/en/api/errors?sdk=http).

Each code below is the value of `error.details.error_code` in the response body.

- `bundle_attachment_not_supported` (HTTP status 400)

  The Bundle has an attachment this API does not support editing, so the Bundle can be changed only in claude.ai.

- `bundle_on_call` (HTTP status 400)

  The Bundle is managed in claude.ai and cannot be changed through the API.

- `cmek_not_ruled_out` (HTTP status 400)

  The request is not supported for an organization that may use customer-managed encryption keys.

- `cmek_operation_unsupported` (HTTP status 400)

  The request is not supported for an organization that uses customer-managed encryption keys.

- `credential_host_restricted` (HTTP status 400)

  The organization has a network rule that blocks, or requires approval for, requests to a host named in this request.

- `domain_limit_exceeded` (HTTP status 400)

  The Bundle already holds the maximum number of Bundle Domains. Only a create request returns this.

- `domain_read_only` (HTTP status 400)

  The Bundle Domain is read-only.

- `api_key_scope_missing` (HTTP status 403)

  The API key lacks the scope the request needs: `read:claude_tag` for a read, `write:claude_tag` for a change.

- `claude_tag_writes_not_enabled` (HTTP status 403)

  Changes through the Claude Tag API are not enabled for the organization.

- `compliance_configuration_restricted` (HTTP status 403)

  The organization's compliance configuration does not let Claude Tag store anything new.

- `organization_level_scoped_api_key_required` (HTTP status 403)

  The credential is not a scoped API key that is bound at the organization level.

- `remote_sessions_not_enabled` (HTTP status 403)

  Remote sessions are not enabled for the organization.

- `domain_already_exists` (HTTP status 409)

  Another Bundle Domain in the same Bundle has the same `match` and `action`.

- `slack_channel_set_up_settings_conflict` (HTTP status 409)

  The request set the channel up, and something else then changed or removed the channel. Nothing in `settings` was stored.

#### Example

```bash
curl "https://api.anthropic.com/v1/organizations/claude_tag/bundles/$BUNDLE_ID/domains/$DOMAIN_ID" \
    -H 'Content-Type: application/json' \
    -H 'anthropic-version: 2026-10-21' \
    -H 'anthropic-beta: experimental-claude-tag-2026-10-21' \
    -H "Authorization: Bearer $ANTHROPIC_API_KEY" \
    -d '{
          "match": {
            "hosts": [
              "example.com",
              "*.example.com"
            ]
          }
        }'
```

##### Response (200)

```json
{
  "id": "apr_01SvpyRQK3nN6eH9uhRA7n1q",
  "action": {
    "type": "allow"
  },
  "bundle_id": "capp_011CZkZjLP1cWxj5EtMmdgbq",
  "created_at": "2026-12-01T17:00:00Z",
  "match": {
    "condition": null,
    "hosts": [
      "example.com"
    ],
    "methods": [
      "GET",
      "HEAD",
      "OPTIONS"
    ],
    "path_patterns": [
      "^/docs(/|$)"
    ],
    "ports": [
      443
    ]
  },
  "read_only": false,
  "type": "bundle_domain",
  "updated_at": "2026-12-01T17:00:00Z"
}
```
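
Because a pattern can match anywhere in the path, the anchors in `^/docs(/|$)` matter. The sketch below compares it with an unanchored `/docs`. The helper `path_covered` and the sample paths are hypothetical, and `grep -E` (POSIX extended regular expressions) is swapped in for RE2, on the assumption that these two simple patterns behave the same in both.

```bash
# Hypothetical helper: returns 0 when the pattern matches anywhere in the path.
# grep -E stands in for RE2 here; the two syntaxes differ for other patterns.
path_covered() {
  printf '%s\n' "$2" | grep -Eq -e "$1"
}

for pattern in '/docs' '^/docs(/|$)'; do
  for request_path in /docs /docs/intro /docsearch /old/docs; do
    if path_covered "$pattern" "$request_path"; then
      echo "$pattern covers $request_path"
    fi
  done
done
```

The unanchored pattern covers all four paths, while the anchored one covers only `/docs` and `/docs/intro`. For an allow, the anchored form avoids letting through paths that merely contain the text.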

### Delete Bundle Domain

**DELETE** `/v1/organizations/claude_tag/bundles/{bundle_id}/domains/{domain_id}`

Delete a Bundle Domain. Requests that it allowed or blocked are then decided by whatever else covers them.
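
A Bundle Domain with `read_only` set to true cannot be deleted through this API, so a script can read it first and skip the delete. This is a minimal sketch: `api` and `delete_if_writable` are hypothetical helpers, and the `grep` check is a simple stand-in for a JSON parser.

```bash
# Hypothetical wrapper: adds the shared headers and fails on HTTP errors (-f).
api() {
  curl -fsS "$@" \
      -H 'anthropic-version: 2026-10-21' \
      -H 'anthropic-beta: experimental-claude-tag-2026-10-21' \
      -H "Authorization: Bearer $ANTHROPIC_API_KEY"
}

# Hypothetical helper. Arguments: bundle ID, domain ID.
delete_if_writable() {
  local url="https://api.anthropic.com/v1/organizations/claude_tag/bundles/$1/domains/$2"
  local current
  current="$(api "$url")" || return 1
  # Delete only when read_only is explicitly false.
  if printf '%s\n' "$current" | grep -Eq '"read_only"[[:space:]]*:[[:space:]]*false'; then
    api -X DELETE "$url"
  else
    echo "skipped $2: read-only" >&2
    return 1
  fi
}
```

Call it as `delete_if_writable "$BUNDLE_ID" "$DOMAIN_ID"`. It makes one read and one change, so the API key needs both `read:claude_tag` and `write:claude_tag`.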

#### Path parameters

- `bundle_id: string`

  The Bundle's identifier, starting with `capp_`.

- `domain_id: string`

  The Bundle Domain's identifier, starting with `apr_`.

#### Headers

- `"anthropic-version": optional string`

  The version of the Claude API you want to use.

  Read more about versioning and our version history [here](https://platform.claude.com/docs/en/api/versioning?sdk=http).

- `"anthropic-beta": optional array of AnthropicBeta`

  This endpoint is in beta: requests must send `experimental-claude-tag-2026-10-21` in this header.

  - `string`

  - `"computer-use-2024-10-22"`

  - `"computer-use-2025-01-24"`

  - `"output-128k-2025-02-19"`

  - `"mcp-client-2025-04-04"`

  - `"mcp-client-2025-11-20"`

  - `"dev-full-thinking-2025-05-14"`

  - `"interleaved-thinking-2025-05-14"`

  - `"code-execution-2025-05-22"`

  - `"context-1m-2025-08-07"`

  - `"context-management-2025-06-27"`

  - `"model-context-window-exceeded-2025-08-26"`

  - `"fast-mode-2026-02-01"`

  - `"output-300k-2026-03-24"`

  - `"user-profiles-2026-03-24"`

  - `"user-profiles-2026-08-18"`

  - `"user-profiles-2026-09-04"`

  - `"advisor-tool-2026-03-01"`

  - `"managed-agents-2026-04-01"`

  - `"dreaming-2026-04-21"`

  - `"thinking-token-count-2026-05-13"`

  - `"server-side-fallback-2026-06-01"`

  - `"server-side-fallback-2026-07-01"`

  - `"fallback-credit-2026-06-01"`

  - `"fallback-credit-2026-07-01"`

  - `"agent-memory-2026-07-22"`

  - `"mid-conversation-tool-changes-2026-07-01"`

  - `"compact-2026-01-12"`

  - `"computer-use-2025-11-24"`

  - `"mcp-tunnels-2026-06-22"`

  - `"structured-outputs-2025-11-13"`

  - `"task-budgets-2026-03-13"`

  - `"thinking-display-updates-2026-08-18"`

  - `"mid-conversation-output-config-2026-07-01"`

  - `"thinking-binding-controls-2026-08-01"`

  - `"mid-conversation-system-clear-at-2026-08-21"`

  - `"compact-2026-09-04"`

  - `"inline-tools-2026-09-15"`

  - `"mcp-client-2026-09-15"`

  - `"ce-plugins-2026-09-01"`

  - `"spend-limit-reads-2026-09-26"`

  - `"telemetry-destinations-2026-08-11"`

  - `"webhooks-2026-10-07"`

  - `"admin-user-sign-out-2026-10-08"`

  - `"message-threads-2026-08-12"`

  - `"analytics-usage-cost-2026-08-24"`

  - `"experimental-claude-tag-2026-10-21"`

  - `"admin-ip-allowlist-2026-10-22"`

  - `"ce-claude-code-managed-settings-2026-10-06"`

  - `"ce-connectors-2026-09-16"`

  - `"ce-project-tags-2026-10-09"`

  - `"efs-2026-10-01"`

  - `"google-managed-data-controls-2026-09-01"`

  - `"mcp-client-2026-11-21"`

  - `"platform-efs-attestation-2026-11-05"`

  - `"resumption-2026-10-08"`

  - `"thinking-display-titles-2026-12-01"`

  - `"user-profiles-billing-2026-10-01"`

#### Returns

- `BetaClaudeTagDeletedBundleDomain object`

  Confirms that a Bundle Domain was deleted.

  - `type: "bundle_domain_deleted"`

  - `bundle_domain_id: string`

    The identifier of the deleted Bundle Domain.

#### Errors

Any method can also return the general [HTTP errors](https://platform.claude.com/docs/en/api/errors?sdk=http).

Each code below is the value of `error.details.error_code` in the response body.

- `bundle_attachment_not_supported` (HTTP status 400)

  The Bundle has an attachment this API does not support editing, so the Bundle can be changed only in claude.ai.

- `bundle_on_call` (HTTP status 400)

  The Bundle is managed in claude.ai and cannot be changed through the API.

- `domain_read_only` (HTTP status 400)

  The Bundle Domain is read-only.

- `api_key_scope_missing` (HTTP status 403)

  The API key lacks the scope the request needs: `read:claude_tag` for a read, `write:claude_tag` for a change.

- `claude_tag_writes_not_enabled` (HTTP status 403)

  Changes through the Claude Tag API are not enabled for the organization.

- `compliance_configuration_restricted` (HTTP status 403)

  The organization's compliance configuration does not let Claude Tag store anything new.

- `organization_level_scoped_api_key_required` (HTTP status 403)

  The credential is not a scoped API key that is bound at the organization level.

- `slack_channel_set_up_settings_conflict` (HTTP status 409)

  The request set the channel up, and something else then changed or removed the channel. Nothing in `settings` was stored.

#### Example

```bash
curl "https://api.anthropic.com/v1/organizations/claude_tag/bundles/$BUNDLE_ID/domains/$DOMAIN_ID" \
    -X DELETE \
    -H 'anthropic-version: 2026-10-21' \
    -H 'anthropic-beta: experimental-claude-tag-2026-10-21' \
    -H "Authorization: Bearer $ANTHROPIC_API_KEY"
```

##### Response (200)

```json
{
  "bundle_domain_id": "bundle_domain_id",
  "type": "bundle_domain_deleted"
}
```

## Claude Tag › Bundles › Targets

### List Bundle Targets

**GET** `/v1/organizations/claude_tag/bundles/{bundle_id}/targets`

List the Slack channels and Slack workspaces a Bundle is attached to, newest first by `created_at`. Only channels and workspaces the organization owns are listed; an attachment to anything else has no Bundle Target.

#### Path parameters

- `bundle_id: string`

  The Bundle's identifier, starting with `capp_`.

#### Query parameters

- `limit: optional number`

  Number of items to return per page, between 1 and 100. Defaults to 20.

  format: int32, maximum: 100

- `page: optional string`

  Opaque cursor from a previous response's `next_page`.

#### Headers

- `"anthropic-version": optional string`

  The version of the Claude API you want to use.

  Read more about versioning and our version history [here](https://platform.claude.com/docs/en/api/versioning?sdk=http).

- `"anthropic-beta": optional array of AnthropicBeta`

  This endpoint is in beta: requests must send `experimental-claude-tag-2026-10-21` in this header.

  - `string`

  - `"computer-use-2024-10-22"`

  - `"computer-use-2025-01-24"`

  - `"output-128k-2025-02-19"`

  - `"mcp-client-2025-04-04"`

  - `"mcp-client-2025-11-20"`

  - `"dev-full-thinking-2025-05-14"`

  - `"interleaved-thinking-2025-05-14"`

  - `"code-execution-2025-05-22"`

  - `"context-1m-2025-08-07"`

  - `"context-management-2025-06-27"`

  - `"model-context-window-exceeded-2025-08-26"`

  - `"fast-mode-2026-02-01"`

  - `"output-300k-2026-03-24"`

  - `"user-profiles-2026-03-24"`

  - `"user-profiles-2026-08-18"`

  - `"user-profiles-2026-09-04"`

  - `"advisor-tool-2026-03-01"`

  - `"managed-agents-2026-04-01"`

  - `"dreaming-2026-04-21"`

  - `"thinking-token-count-2026-05-13"`

  - `"server-side-fallback-2026-06-01"`

  - `"server-side-fallback-2026-07-01"`

  - `"fallback-credit-2026-06-01"`

  - `"fallback-credit-2026-07-01"`

  - `"agent-memory-2026-07-22"`

  - `"mid-conversation-tool-changes-2026-07-01"`

  - `"compact-2026-01-12"`

  - `"computer-use-2025-11-24"`

  - `"mcp-tunnels-2026-06-22"`

  - `"structured-outputs-2025-11-13"`

  - `"task-budgets-2026-03-13"`

  - `"thinking-display-updates-2026-08-18"`

  - `"mid-conversation-output-config-2026-07-01"`

  - `"thinking-binding-controls-2026-08-01"`

  - `"mid-conversation-system-clear-at-2026-08-21"`

  - `"compact-2026-09-04"`

  - `"inline-tools-2026-09-15"`

  - `"mcp-client-2026-09-15"`

  - `"ce-plugins-2026-09-01"`

  - `"spend-limit-reads-2026-09-26"`

  - `"telemetry-destinations-2026-08-11"`

  - `"webhooks-2026-10-07"`

  - `"admin-user-sign-out-2026-10-08"`

  - `"message-threads-2026-08-12"`

  - `"analytics-usage-cost-2026-08-24"`

  - `"experimental-claude-tag-2026-10-21"`

  - `"admin-ip-allowlist-2026-10-22"`

  - `"ce-claude-code-managed-settings-2026-10-06"`

  - `"ce-connectors-2026-09-16"`

  - `"ce-project-tags-2026-10-09"`

  - `"efs-2026-10-01"`

  - `"google-managed-data-controls-2026-09-01"`

  - `"mcp-client-2026-11-21"`

  - `"platform-efs-attestation-2026-11-05"`

  - `"resumption-2026-10-08"`

  - `"thinking-display-titles-2026-12-01"`

  - `"user-profiles-billing-2026-10-01"`

#### Returns

- `data: array of BetaClaudeTagBundleTarget`

  Bundle Targets on this page, newest first.

  - `BetaClaudeTagSlackChannelBundleTarget object`

    One Bundle attached to one Slack channel. The Bundle can be used in that channel only.

    - `type: "slack_channel"`

    - `id: string`

      The Bundle Target's opaque identifier. Starts with `btgt_`. It is unique to the Bundle Target, and the same Bundle and target always produce the same identifier, even after a detach and a new attach.

    - `created_at: string`

      Time the Bundle was attached.

      format: date-time

    - `slack_channel_id: string`

      The identifier of the Slack channel the Bundle is attached to, starting with `slch_`. It is the channel object's `id`, not Slack's `channel_id`.

  - `BetaClaudeTagSlackWorkspaceBundleTarget object`

    One Bundle attached to one Slack workspace. The Bundle can be used in the workspace and in every channel in it.

    - `type: "slack_workspace"`

    - `id: string`

      The Bundle Target's opaque identifier. Starts with `btgt_`. It is unique to the Bundle Target, and the same Bundle and target always produce the same identifier, even after a detach and a new attach.

    - `created_at: string`

      Time the Bundle was attached.

      format: date-time

    - `slack_workspace_id: string`

      The identifier of the Slack workspace the Bundle is attached to, starting with `slws_`.

- `next_page: string or null`

  Cursor for the next page. Null on the last page.
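
To read every Bundle Target, pass each `next_page` value back as `page` until it is null. A minimal sketch of that loop follows. The helpers `fetch_page` and `list_all_targets` are hypothetical, and the `sed` expression stands in for a JSON parser, assuming the cursor contains no JSON escape sequences.

```bash
# Hypothetical helper: fetches one page. Arguments: bundle ID, cursor (may be empty).
fetch_page() {
  local bundle_id="$1" cursor="$2"
  set -- --data-urlencode 'limit=100'
  if [ -n "$cursor" ]; then
    # The cursor is opaque, so it is URL-encoded and passed back unchanged.
    set -- "$@" --data-urlencode "page=$cursor"
  fi
  # -G sends the data as query parameters on a GET request.
  curl -fsS -G "https://api.anthropic.com/v1/organizations/claude_tag/bundles/$bundle_id/targets" "$@" \
      -H 'anthropic-version: 2026-10-21' \
      -H 'anthropic-beta: experimental-claude-tag-2026-10-21' \
      -H "Authorization: Bearer $ANTHROPIC_API_KEY"
}

# Hypothetical helper: prints every page's body. Argument: bundle ID.
list_all_targets() {
  local next='' body
  while :; do
    body="$(fetch_page "$1" "$next")" || return 1
    printf '%s\n' "$body"
    # A null next_page is not a quoted string, so this yields an empty value.
    # Assumption: the cursor has no JSON escape sequences.
    next="$(printf '%s\n' "$body" |
      sed -n 's/.*"next_page"[[:space:]]*:[[:space:]]*"\([^"]*\)".*/\1/p')"
    [ -n "$next" ] || break
  done
}
```

Call it as `list_all_targets "$BUNDLE_ID"`. Setting `limit` to its maximum of 100 keeps the number of requests low.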

#### Errors

Any method can also return the general [HTTP errors](https://platform.claude.com/docs/en/api/errors?sdk=http).

Each code below is the value of `error.details.error_code` in the response body.

- `api_key_scope_missing` (HTTP status 403)

  The API key lacks the scope the request needs: `read:claude_tag` for a read, `write:claude_tag` for a change.

- `claude_tag_writes_not_enabled` (HTTP status 403)

  Changes through the Claude Tag API are not enabled for the organization.

- `compliance_configuration_restricted` (HTTP status 403)

  The organization's compliance configuration does not let Claude Tag store anything new.

- `organization_level_scoped_api_key_required` (HTTP status 403)

  The credential is not a scoped API key that is bound at the organization level.

#### Example

```bash
curl "https://api.anthropic.com/v1/organizations/claude_tag/bundles/$BUNDLE_ID/targets" \
    -H 'anthropic-version: 2026-10-21' \
    -H 'anthropic-beta: experimental-claude-tag-2026-10-21' \
    -H "Authorization: Bearer $ANTHROPIC_API_KEY"
```

##### Response (200)

```json
{
  "data": [
    {
      "id": "id",
      "created_at": "2019-12-27T18:11:19.117Z",
      "slack_channel_id": "slack_channel_id",
      "type": "slack_channel"
    }
  ],
  "next_page": "next_page"
}
```

### Attach Bundle

**POST** `/v1/organizations/claude_tag/bundles/{bundle_id}/targets`

Attach a Bundle to a Slack channel or a Slack workspace. A Bundle attached to a workspace can be used in the workspace and in every channel in it. Attaching a Bundle to a channel or workspace it is already attached to returns the existing Bundle Target. The channel or workspace must already be set up: attaching never sets a channel up. A Bundle cannot be attached to a group direct message; such a request returns 400.

#### Path parameters

- `bundle_id: string`

  The Bundle's identifier, starting with `capp_`.

#### Headers

- `"anthropic-version": optional string`

  The version of the Claude API you want to use.

  Read more about versioning and our version history [here](https://platform.claude.com/docs/en/api/versioning?sdk=http).

- `"anthropic-beta": optional array of AnthropicBeta`

  This endpoint is in beta: requests must send `experimental-claude-tag-2026-10-21` in this header.

  - `string`

  - `"computer-use-2024-10-22"`

  - `"computer-use-2025-01-24"`

  - `"output-128k-2025-02-19"`

  - `"mcp-client-2025-04-04"`

  - `"mcp-client-2025-11-20"`

  - `"dev-full-thinking-2025-05-14"`

  - `"interleaved-thinking-2025-05-14"`

  - `"code-execution-2025-05-22"`

  - `"context-1m-2025-08-07"`

  - `"context-management-2025-06-27"`

  - `"model-context-window-exceeded-2025-08-26"`

  - `"fast-mode-2026-02-01"`

  - `"output-300k-2026-03-24"`

  - `"user-profiles-2026-03-24"`

  - `"user-profiles-2026-08-18"`

  - `"user-profiles-2026-09-04"`

  - `"advisor-tool-2026-03-01"`

  - `"managed-agents-2026-04-01"`

  - `"dreaming-2026-04-21"`

  - `"thinking-token-count-2026-05-13"`

  - `"server-side-fallback-2026-06-01"`

  - `"server-side-fallback-2026-07-01"`

  - `"fallback-credit-2026-06-01"`

  - `"fallback-credit-2026-07-01"`

  - `"agent-memory-2026-07-22"`

  - `"mid-conversation-tool-changes-2026-07-01"`

  - `"compact-2026-01-12"`

  - `"computer-use-2025-11-24"`

  - `"mcp-tunnels-2026-06-22"`

  - `"structured-outputs-2025-11-13"`

  - `"task-budgets-2026-03-13"`

  - `"thinking-display-updates-2026-08-18"`

  - `"mid-conversation-output-config-2026-07-01"`

  - `"thinking-binding-controls-2026-08-01"`

  - `"mid-conversation-system-clear-at-2026-08-21"`

  - `"compact-2026-09-04"`

  - `"inline-tools-2026-09-15"`

  - `"mcp-client-2026-09-15"`

  - `"ce-plugins-2026-09-01"`

  - `"spend-limit-reads-2026-09-26"`

  - `"telemetry-destinations-2026-08-11"`

  - `"webhooks-2026-10-07"`

  - `"admin-user-sign-out-2026-10-08"`

  - `"message-threads-2026-08-12"`

  - `"analytics-usage-cost-2026-08-24"`

  - `"experimental-claude-tag-2026-10-21"`

  - `"admin-ip-allowlist-2026-10-22"`

  - `"ce-claude-code-managed-settings-2026-10-06"`

  - `"ce-connectors-2026-09-16"`

  - `"ce-project-tags-2026-10-09"`

  - `"efs-2026-10-01"`

  - `"google-managed-data-controls-2026-09-01"`

  - `"mcp-client-2026-11-21"`

  - `"platform-efs-attestation-2026-11-05"`

  - `"resumption-2026-10-08"`

  - `"thinking-display-titles-2026-12-01"`

  - `"user-profiles-billing-2026-10-01"`

#### Body parameters

- `target: BetaClaudeTagBundleTargetCreate`

  - `BetaClaudeTagSlackChannelBundleTargetCreate object`

    Attach the Bundle to a Slack channel.

    - `type: "slack_channel"`

    - `slack_channel_id: string`

      The identifier of the Slack channel to attach the Bundle to, starting with `slch_`. It is the channel object's `id`, not Slack's `channel_id`.

      minLength: 8, maxLength: 64

  - `BetaClaudeTagSlackWorkspaceBundleTargetCreate object`

    Attach the Bundle to a Slack workspace.

    - `type: "slack_workspace"`

    - `slack_workspace_id: string`

      The identifier of the Slack workspace to attach the Bundle to, starting with `slws_`.

      minLength: 8, maxLength: 64
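
Both variants pair a `type` with one identifier field, so the identifier's prefix is enough to pick the variant. Here is a minimal sketch, assuming the target object is sent as the top-level request body (as in this endpoint's curl example) and that identifiers contain no characters that need JSON escaping. `build_target_body` is a hypothetical helper, not part of the API.

```bash
# Hypothetical helper: print the JSON body for an Attach Bundle request.
# Assumption: the identifier needs no JSON escaping.
build_target_body() {
  local id="$1"
  local target_type

  # Documented bounds for both identifiers: minLength 8, maxLength 64.
  if [ "${#id}" -lt 8 ] || [ "${#id}" -gt 64 ]; then
    echo "identifier must be 8 to 64 characters long" >&2
    return 1
  fi

  # The prefix selects the variant. Identifiers with any other prefix are rejected.
  case "$id" in
    slch_*) target_type="slack_channel" ;;
    slws_*) target_type="slack_workspace" ;;
    *)
      echo "identifier must start with slch_ or slws_" >&2
      return 1
      ;;
  esac

  # In both variants the identifier field is the type followed by "_id".
  printf '{"type":"%s","%s_id":"%s"}\n' "$target_type" "$target_type" "$id"
}

build_target_body "slch_01SvpyRQK3nN6eH9uhRA7n1q"
# prints {"type":"slack_channel","slack_channel_id":"slch_01SvpyRQK3nN6eH9uhRA7n1q"}
```

Checking the prefix locally can catch Slack's own `channel_id` being passed by mistake before a request is sent.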

#### Returns

- `BetaClaudeTagBundleTarget = BetaClaudeTagSlackChannelBundleTarget or BetaClaudeTagSlackWorkspaceBundleTarget`

  One Bundle attached to one Slack channel or one Slack workspace. More target types can be added.

  - `BetaClaudeTagSlackChannelBundleTarget object`

    One Bundle attached to one Slack channel. The Bundle can be used in that channel only.

    - `type: "slack_channel"`

    - `id: string`

      The Bundle Target's opaque identifier, starting with `btgt_`. No two Bundle Targets share an identifier, and the same Bundle and target always produce the same identifier, even after a detach and a new attach.

    - `created_at: string`

      Time the Bundle was attached.

      format: date-time

    - `slack_channel_id: string`

      The identifier of the Slack channel the Bundle is attached to, starting with `slch_`. It is the channel object's `id`, not Slack's `channel_id`.

  - `BetaClaudeTagSlackWorkspaceBundleTarget object`

    One Bundle attached to one Slack workspace. The Bundle can be used in the workspace and in every channel in it.

    - `type: "slack_workspace"`

    - `id: string`

      The Bundle Target's opaque identifier, starting with `btgt_`. No two Bundle Targets share an identifier, and the same Bundle and target always produce the same identifier, even after a detach and a new attach.

    - `created_at: string`

      Time the Bundle was attached.

      format: date-time

    - `slack_workspace_id: string`

      The identifier of the Slack workspace the Bundle is attached to, starting with `slws_`.
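
Because the set of target types can grow, a client may want to branch on `type` and keep a fallback for values it does not recognize. The sketch below is one way to do that. `json_field` and `describe_target` are hypothetical helpers, the sample identifiers are made up, and it assumes a flat object with plain string values.

```bash
# Hypothetical helper: print the string value of key $2 in the flat JSON object $1.
# Assumption: values contain no escaped quotes. A real JSON parser is safer.
json_field() {
  printf '%s' "$1" | tr -d '\n' |
    sed -n "s/.*\"$2\"[[:space:]]*:[[:space:]]*\"\([^\"]*\)\".*/\1/p"
}

# Hypothetical helper: describe a Bundle Target according to its type.
describe_target() {
  case "$(json_field "$1" type)" in
    slack_channel)   echo "channel $(json_field "$1" slack_channel_id)" ;;
    slack_workspace) echo "workspace $(json_field "$1" slack_workspace_id)" ;;
    *)               echo "unrecognized target type $(json_field "$1" type)" ;;
  esac
}

# Made-up identifiers, for illustration only.
describe_target '{"id": "btgt_example", "slack_workspace_id": "slws_example", "type": "slack_workspace"}'
# prints workspace slws_example
```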

#### Errors

Any method can also return the general [HTTP errors](https://platform.claude.com/docs/en/api/errors?sdk=http).

Each code below is the value of `error.details.error_code` in the response body.

- `api_key_scope_missing` (HTTP status 403)

  The API key lacks the scope the request needs: `read:claude_tag` for a read, `write:claude_tag` for a change.

- `claude_tag_writes_not_enabled` (HTTP status 403)

  Changes through the Claude Tag API are not enabled for the organization.

- `compliance_configuration_restricted` (HTTP status 403)

  The organization's compliance configuration does not let Claude Tag store anything new.

- `organization_level_scoped_api_key_required` (HTTP status 403)

  The credential is not a scoped API key that is bound at the organization level.
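
All four codes share HTTP status 403, so the status alone does not tell them apart. A minimal sketch of branching on `error.details.error_code` follows. `explain_error` is a hypothetical helper, its messages are illustrative wording rather than API output, and the sample body is trimmed to the one field it reads.

```bash
# Hypothetical helper: turn an Attach Bundle error body into a short hint.
# Assumption: "error_code" appears once in the body, at error.details.error_code.
explain_error() {
  local code
  code=$(printf '%s' "$1" | tr -d '\n' |
    sed -n 's/.*"error_code"[[:space:]]*:[[:space:]]*"\([^"]*\)".*/\1/p')

  case "$code" in
    # Attaching is a change, so the write scope is the relevant one.
    api_key_scope_missing) echo "key needs write:claude_tag" ;;
    claude_tag_writes_not_enabled) echo "writes are not enabled for the organization" ;;
    compliance_configuration_restricted) echo "compliance configuration blocks new data" ;;
    organization_level_scoped_api_key_required) echo "use an organization-level scoped key" ;;
    # No code, or one not listed here: fall back to the general HTTP errors.
    *) echo "see the general HTTP errors" ;;
  esac
}

# Trimmed sample body, for illustration only.
explain_error '{"error": {"details": {"error_code": "api_key_scope_missing"}}}'
# prints key needs write:claude_tag
```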

#### Example

```bash
curl "https://api.anthropic.com/v1/organizations/claude_tag/bundles/$BUNDLE_ID/targets" \
    -H 'Content-Type: application/json' \
    -H 'anthropic-version: 2026-10-21' \
    -H 'anthropic-beta: experimental-claude-tag-2026-10-21' \
    -H "Authorization: Bearer $ANTHROPIC_API_KEY" \
    -d '{
          "slack_channel_id": "slch_01SvpyRQK3nN6eH9uhRA7n1q",
          "type": "slack_channel"
        }'
```

##### Response (200)

```json
{
  "id": "id",
  "created_at": "2019-12-27T18:11:19.117Z",
  "slack_channel_id": "slack_channel_id",
  "type": "slack_channel"
}
```
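
The example above attaches to a channel. As a sketch of the workspace variant, the function below sends a `slack_workspace` body with the same URL and headers, then prints the returned `id`, which Get Bundle Target and Detach Bundle take as `target_id`. `attach_to_workspace` is a hypothetical helper, and it assumes `ANTHROPIC_API_KEY` is set and the response is a flat JSON object.

```bash
# Hypothetical helper: attach Bundle $1 (capp_...) to workspace $2 (slws_...)
# and print the Bundle Target's identifier (btgt_...).
attach_to_workspace() {
  local response
  # --fail makes curl exit non-zero on HTTP 400 and above.
  response=$(curl -sS --fail \
    "https://api.anthropic.com/v1/organizations/claude_tag/bundles/$1/targets" \
    -H 'Content-Type: application/json' \
    -H 'anthropic-version: 2026-10-21' \
    -H 'anthropic-beta: experimental-claude-tag-2026-10-21' \
    -H "Authorization: Bearer $ANTHROPIC_API_KEY" \
    -d "{\"type\": \"slack_workspace\", \"slack_workspace_id\": \"$2\"}") || return 1

  # Assumption: flat JSON. The leading quote keeps "slack_workspace_id" from matching.
  printf '%s' "$response" | tr -d '\n' |
    sed -n 's/.*"id"[[:space:]]*:[[:space:]]*"\([^"]*\)".*/\1/p'
}
```

For example, `TARGET_ID=$(attach_to_workspace "$BUNDLE_ID" "$WORKSPACE_ID")`, where `WORKSPACE_ID` is a placeholder for a `slws_` identifier.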

### Get Bundle Target

**GET** `/v1/organizations/claude_tag/bundles/{bundle_id}/targets/{target_id}`

Get one Bundle Target. Returns 404 when `target_id` identifies a Bundle Target that belongs to another Bundle, or when the Bundle Target was detached.

#### Path parameters

- `bundle_id: string`

  The Bundle's identifier, starting with `capp_`.

- `target_id: string`

  The Bundle Target's identifier, starting with `btgt_`. Attach Bundle and List Bundle Targets return it. It is never the identifier of the channel or workspace.

#### Headers

- `"anthropic-version": optional string`

  The version of the Claude API you want to use.

  Read more about [versioning and our version history](https://platform.claude.com/docs/en/api/versioning?sdk=http).

- `"anthropic-beta": optional array of AnthropicBeta`

  This endpoint is in beta: requests must send `experimental-claude-tag-2026-10-21` in this header.

  - `string`

  - `"computer-use-2024-10-22"`

  - `"computer-use-2025-01-24"`

  - `"output-128k-2025-02-19"`

  - `"mcp-client-2025-04-04"`

  - `"mcp-client-2025-11-20"`

  - `"dev-full-thinking-2025-05-14"`

  - `"interleaved-thinking-2025-05-14"`

  - `"code-execution-2025-05-22"`

  - `"context-1m-2025-08-07"`

  - `"context-management-2025-06-27"`

  - `"model-context-window-exceeded-2025-08-26"`

  - `"fast-mode-2026-02-01"`

  - `"output-300k-2026-03-24"`

  - `"user-profiles-2026-03-24"`

  - `"user-profiles-2026-08-18"`

  - `"user-profiles-2026-09-04"`

  - `"advisor-tool-2026-03-01"`

  - `"managed-agents-2026-04-01"`

  - `"dreaming-2026-04-21"`

  - `"thinking-token-count-2026-05-13"`

  - `"server-side-fallback-2026-06-01"`

  - `"server-side-fallback-2026-07-01"`

  - `"fallback-credit-2026-06-01"`

  - `"fallback-credit-2026-07-01"`

  - `"agent-memory-2026-07-22"`

  - `"mid-conversation-tool-changes-2026-07-01"`

  - `"compact-2026-01-12"`

  - `"computer-use-2025-11-24"`

  - `"mcp-tunnels-2026-06-22"`

  - `"structured-outputs-2025-11-13"`

  - `"task-budgets-2026-03-13"`

  - `"thinking-display-updates-2026-08-18"`

  - `"mid-conversation-output-config-2026-07-01"`

  - `"thinking-binding-controls-2026-08-01"`

  - `"mid-conversation-system-clear-at-2026-08-21"`

  - `"compact-2026-09-04"`

  - `"inline-tools-2026-09-15"`

  - `"mcp-client-2026-09-15"`

  - `"ce-plugins-2026-09-01"`

  - `"spend-limit-reads-2026-09-26"`

  - `"telemetry-destinations-2026-08-11"`

  - `"webhooks-2026-10-07"`

  - `"admin-user-sign-out-2026-10-08"`

  - `"message-threads-2026-08-12"`

  - `"analytics-usage-cost-2026-08-24"`

  - `"experimental-claude-tag-2026-10-21"`

  - `"admin-ip-allowlist-2026-10-22"`

  - `"ce-claude-code-managed-settings-2026-10-06"`

  - `"ce-connectors-2026-09-16"`

  - `"ce-project-tags-2026-10-09"`

  - `"efs-2026-10-01"`

  - `"google-managed-data-controls-2026-09-01"`

  - `"mcp-client-2026-11-21"`

  - `"platform-efs-attestation-2026-11-05"`

  - `"resumption-2026-10-08"`

  - `"thinking-display-titles-2026-12-01"`

  - `"user-profiles-billing-2026-10-01"`

#### Returns

- `BetaClaudeTagBundleTarget = BetaClaudeTagSlackChannelBundleTarget or BetaClaudeTagSlackWorkspaceBundleTarget`

  One Bundle attached to one Slack channel or one Slack workspace. More target types can be added.

  - `BetaClaudeTagSlackChannelBundleTarget object`

    One Bundle attached to one Slack channel. The Bundle can be used in that channel only.

    - `type: "slack_channel"`

    - `id: string`

      The Bundle Target's opaque identifier, starting with `btgt_`. No two Bundle Targets share an identifier, and the same Bundle and target always produce the same identifier, even after a detach and a new attach.

    - `created_at: string`

      Time the Bundle was attached.

      format: date-time

    - `slack_channel_id: string`

      The identifier of the Slack channel the Bundle is attached to, starting with `slch_`. It is the channel object's `id`, not Slack's `channel_id`.

  - `BetaClaudeTagSlackWorkspaceBundleTarget object`

    One Bundle attached to one Slack workspace. The Bundle can be used in the workspace and in every channel in it.

    - `type: "slack_workspace"`

    - `id: string`

      The Bundle Target's opaque identifier, starting with `btgt_`. No two Bundle Targets share an identifier, and the same Bundle and target always produce the same identifier, even after a detach and a new attach.

    - `created_at: string`

      Time the Bundle was attached.

      format: date-time

    - `slack_workspace_id: string`

      The identifier of the Slack workspace the Bundle is attached to, starting with `slws_`.

#### Errors

Any method can also return the general [HTTP errors](https://platform.claude.com/docs/en/api/errors?sdk=http).

Each code below is the value of `error.details.error_code` in the response body.

- `api_key_scope_missing` (HTTP status 403)

  The API key lacks the scope the request needs: `read:claude_tag` for a read, `write:claude_tag` for a change.

- `claude_tag_writes_not_enabled` (HTTP status 403)

  Changes through the Claude Tag API are not enabled for the organization.

- `compliance_configuration_restricted` (HTTP status 403)

  The organization's compliance configuration does not let Claude Tag store anything new.

- `organization_level_scoped_api_key_required` (HTTP status 403)

  The credential is not a scoped API key that is bound at the organization level.

#### Example

```bash
curl "https://api.anthropic.com/v1/organizations/claude_tag/bundles/$BUNDLE_ID/targets/$TARGET_ID" \
    -H 'anthropic-version: 2026-10-21' \
    -H 'anthropic-beta: experimental-claude-tag-2026-10-21' \
    -H "Authorization: Bearer $ANTHROPIC_API_KEY"
```

##### Response (200)

```json
{
  "id": "id",
  "created_at": "2019-12-27T18:11:19.117Z",
  "slack_channel_id": "slack_channel_id",
  "type": "slack_channel"
}
```
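
Since a Bundle Target's identifier stays the same across a detach and a new attach, a stored `target_id` can be used to check whether the Bundle is currently attached. A minimal sketch based on the status code alone, assuming `ANTHROPIC_API_KEY` is set; `target_state` is a hypothetical helper and its output strings are illustrative.

```bash
# Hypothetical helper: report whether Bundle Target $2 exists for Bundle $1.
target_state() {
  local http_code
  # Discard the body and keep only the HTTP status code.
  http_code=$(curl -sS -o /dev/null -w '%{http_code}' \
    "https://api.anthropic.com/v1/organizations/claude_tag/bundles/$1/targets/$2" \
    -H 'anthropic-version: 2026-10-21' \
    -H 'anthropic-beta: experimental-claude-tag-2026-10-21' \
    -H "Authorization: Bearer $ANTHROPIC_API_KEY") || return 1

  case "$http_code" in
    200) echo "attached" ;;
    # Detached, or the identifier belongs to another Bundle.
    404) echo "not found" ;;
    *)
      echo "unexpected status $http_code" >&2
      return 1
      ;;
  esac
}
```

For example, `target_state "$BUNDLE_ID" "$TARGET_ID"`. The status alone does not say which of the 404 cases applies.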

### Detach Bundle

**DELETE** `/v1/organizations/claude_tag/bundles/{bundle_id}/targets/{target_id}`

Detach a Bundle from a Slack channel or a Slack workspace. A repeated detach returns 404.

#### Path parameters

- `bundle_id: string`

  The Bundle's identifier, starting with `capp_`.

- `target_id: string`

  The Bundle Target's identifier, starting with `btgt_`. Attach Bundle and List Bundle Targets return it. It is never the identifier of the channel or workspace.

#### Headers

- `"anthropic-version": optional string`

  The version of the Claude API you want to use.

  Read more about [versioning and our version history](https://platform.claude.com/docs/en/api/versioning?sdk=http).

- `"anthropic-beta": optional array of AnthropicBeta`

  This endpoint is in beta: requests must send `experimental-claude-tag-2026-10-21` in this header.

  - `string`

  - `"computer-use-2024-10-22"`

  - `"computer-use-2025-01-24"`

  - `"output-128k-2025-02-19"`

  - `"mcp-client-2025-04-04"`

  - `"mcp-client-2025-11-20"`

  - `"dev-full-thinking-2025-05-14"`

  - `"interleaved-thinking-2025-05-14"`

  - `"code-execution-2025-05-22"`

  - `"context-1m-2025-08-07"`

  - `"context-management-2025-06-27"`

  - `"model-context-window-exceeded-2025-08-26"`

  - `"fast-mode-2026-02-01"`

  - `"output-300k-2026-03-24"`

  - `"user-profiles-2026-03-24"`

  - `"user-profiles-2026-08-18"`

  - `"user-profiles-2026-09-04"`

  - `"advisor-tool-2026-03-01"`

  - `"managed-agents-2026-04-01"`

  - `"dreaming-2026-04-21"`

  - `"thinking-token-count-2026-05-13"`

  - `"server-side-fallback-2026-06-01"`

  - `"server-side-fallback-2026-07-01"`

  - `"fallback-credit-2026-06-01"`

  - `"fallback-credit-2026-07-01"`

  - `"agent-memory-2026-07-22"`

  - `"mid-conversation-tool-changes-2026-07-01"`

  - `"compact-2026-01-12"`

  - `"computer-use-2025-11-24"`

  - `"mcp-tunnels-2026-06-22"`

  - `"structured-outputs-2025-11-13"`

  - `"task-budgets-2026-03-13"`

  - `"thinking-display-updates-2026-08-18"`

  - `"mid-conversation-output-config-2026-07-01"`

  - `"thinking-binding-controls-2026-08-01"`

  - `"mid-conversation-system-clear-at-2026-08-21"`

  - `"compact-2026-09-04"`

  - `"inline-tools-2026-09-15"`

  - `"mcp-client-2026-09-15"`

  - `"ce-plugins-2026-09-01"`

  - `"spend-limit-reads-2026-09-26"`

  - `"telemetry-destinations-2026-08-11"`

  - `"webhooks-2026-10-07"`

  - `"admin-user-sign-out-2026-10-08"`

  - `"message-threads-2026-08-12"`

  - `"analytics-usage-cost-2026-08-24"`

  - `"experimental-claude-tag-2026-10-21"`

  - `"admin-ip-allowlist-2026-10-22"`

  - `"ce-claude-code-managed-settings-2026-10-06"`

  - `"ce-connectors-2026-09-16"`

  - `"ce-project-tags-2026-10-09"`

  - `"efs-2026-10-01"`

  - `"google-managed-data-controls-2026-09-01"`

  - `"mcp-client-2026-11-21"`

  - `"platform-efs-attestation-2026-11-05"`

  - `"resumption-2026-10-08"`

  - `"thinking-display-titles-2026-12-01"`

  - `"user-profiles-billing-2026-10-01"`

#### Returns

- `BetaClaudeTagDeletedBundleTarget object`

  Confirms that a Bundle was detached.

  - `type: "bundle_target_deleted"`

  - `bundle_target_id: string`

    The identifier the Bundle Target had.

  - `id: string`

    **Deprecated**: Use `bundle_target_id` instead. It always has the same value as `id`.

    The identifier the Bundle Target had.

#### Errors

Any method can also return the general [HTTP errors](https://platform.claude.com/docs/en/api/errors?sdk=http).

Each code below is the value of `error.details.error_code` in the response body.

- `api_key_scope_missing` (HTTP status 403)

  The API key lacks the scope the request needs: `read:claude_tag` for a read, `write:claude_tag` for a change.

- `claude_tag_writes_not_enabled` (HTTP status 403)

  Changes through the Claude Tag API are not enabled for the organization.

- `compliance_configuration_restricted` (HTTP status 403)

  The organization's compliance configuration does not let Claude Tag store anything new.

- `organization_level_scoped_api_key_required` (HTTP status 403)

  The credential is not a scoped API key that is bound at the organization level.

#### Example

```bash
curl "https://api.anthropic.com/v1/organizations/claude_tag/bundles/$BUNDLE_ID/targets/$TARGET_ID" \
    -X DELETE \
    -H 'anthropic-version: 2026-10-21' \
    -H 'anthropic-beta: experimental-claude-tag-2026-10-21' \
    -H "Authorization: Bearer $ANTHROPIC_API_KEY"
```

##### Response (200)

```json
{
  "id": "id",
  "bundle_target_id": "bundle_target_id",
  "type": "bundle_target_deleted"
}
```
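
A repeated detach returns 404, so a script that may run more than once could treat that status as "nothing left to detach". The sketch below takes that approach and reads `bundle_target_id` rather than the deprecated `id`. `detach_target` is a hypothetical helper, and it assumes `ANTHROPIC_API_KEY` is set, the response is a flat JSON object, and both identifiers passed in are correct.

```bash
# Hypothetical helper: detach Bundle Target $2 from Bundle $1, tolerating repeats.
detach_target() {
  local response http_code detached_id
  # -w appends the status code on its own line after the body.
  response=$(curl -sS -X DELETE -w '\n%{http_code}' \
    "https://api.anthropic.com/v1/organizations/claude_tag/bundles/$1/targets/$2" \
    -H 'anthropic-version: 2026-10-21' \
    -H 'anthropic-beta: experimental-claude-tag-2026-10-21' \
    -H "Authorization: Bearer $ANTHROPIC_API_KEY") || return 1
  http_code=$(printf '%s\n' "$response" | tail -n 1)

  case "$http_code" in
    200)
      # Read bundle_target_id, because id is deprecated. Assumption: flat JSON.
      detached_id=$(printf '%s' "$response" | tr -d '\n' |
        sed -n 's/.*"bundle_target_id"[[:space:]]*:[[:space:]]*"\([^"]*\)".*/\1/p')
      echo "detached $detached_id"
      ;;
    # Assumption: the identifiers are correct, so 404 means a repeated detach.
    404) echo "already detached" ;;
    *)
      echo "unexpected status $http_code" >&2
      return 1
      ;;
  esac
}
```

For example, `detach_target "$BUNDLE_ID" "$TARGET_ID"`. Treating 404 as success can hide a mistyped identifier, so this suits cases where `target_id` was stored from an earlier response.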