---
title: Compliance Settings
url: https://platform.claude.com/docs/en/api/beta/organization/compliance_settings
---

# Compliance Settings

## Get Compliance Settings

**GET** `/v1/organizations/compliance_settings`

Retrieve your organization's Compliance Settings.

Compliance Settings is a singleton resource: each organization has exactly
one, addressed without an identifier. The `state` field reflects whether the
Compliance API is enabled. An organization with a parent organization reads
the state inherited from the parent's configuration, unless the Compliance API
is turned on for that organization itself, in which case it reads `enabled`.
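
The inheritance rule can be modeled as a small function. This is a sketch of
one reading of the rule, not the server's implementation. The
`effective_state` helper and its two arguments are hypothetical; the API
returns only the resolved `state`.

```bash
# Hypothetical helper that models how the reported state appears to resolve.
#   $1: the organization's own setting ("enabled" or "disabled")
#   $2: the parent's state, or an empty string if there is no parent
effective_state() {
  if [ "$1" = "enabled" ]; then
    echo "enabled"   # on for the organization itself
  elif [ -n "$2" ]; then
    echo "$2"        # otherwise inherited from the parent
  else
    echo "$1"        # no parent: the organization's own setting applies
  fi
}

effective_state disabled enabled   # prints "enabled"
effective_state enabled disabled   # prints "enabled"
effective_state disabled disabled  # prints "disabled"
```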

### Headers

- `"anthropic-version": optional string`

  The version of the Claude API you want to use.

  For details and the version history, see [versioning](https://platform.claude.com/docs/en/api/versioning?sdk=http).

- `"anthropic-beta": optional array of AnthropicBeta`

  Send `efs-2026-10-01` in this header to use this endpoint's beta features: additional parameters, accepted values, and response fields.

  - `string`

  - `"computer-use-2024-10-22"`

  - `"computer-use-2025-01-24"`

  - `"output-128k-2025-02-19"`

  - `"mcp-client-2025-04-04"`

  - `"mcp-client-2025-11-20"`

  - `"dev-full-thinking-2025-05-14"`

  - `"interleaved-thinking-2025-05-14"`

  - `"code-execution-2025-05-22"`

  - `"context-1m-2025-08-07"`

  - `"context-management-2025-06-27"`

  - `"model-context-window-exceeded-2025-08-26"`

  - `"fast-mode-2026-02-01"`

  - `"output-300k-2026-03-24"`

  - `"user-profiles-2026-03-24"`

  - `"user-profiles-2026-08-18"`

  - `"user-profiles-2026-09-04"`

  - `"advisor-tool-2026-03-01"`

  - `"managed-agents-2026-04-01"`

  - `"dreaming-2026-04-21"`

  - `"thinking-token-count-2026-05-13"`

  - `"server-side-fallback-2026-06-01"`

  - `"server-side-fallback-2026-07-01"`

  - `"fallback-credit-2026-06-01"`

  - `"fallback-credit-2026-07-01"`

  - `"agent-memory-2026-07-22"`

  - `"mid-conversation-tool-changes-2026-07-01"`

  - `"compact-2026-01-12"`

  - `"computer-use-2025-11-24"`

  - `"mcp-tunnels-2026-06-22"`

  - `"structured-outputs-2025-11-13"`

  - `"task-budgets-2026-03-13"`

  - `"thinking-display-updates-2026-08-18"`

  - `"mid-conversation-output-config-2026-07-01"`

  - `"thinking-binding-controls-2026-08-01"`

  - `"mid-conversation-system-clear-at-2026-08-21"`

  - `"compact-2026-09-04"`

  - `"inline-tools-2026-09-15"`

  - `"mcp-client-2026-09-15"`

  - `"ce-plugins-2026-09-01"`

  - `"spend-limit-reads-2026-09-26"`

  - `"telemetry-destinations-2026-08-11"`

  - `"webhooks-2026-10-07"`

  - `"admin-user-sign-out-2026-10-08"`

  - `"message-threads-2026-08-12"`

  - `"analytics-usage-cost-2026-08-24"`

  - `"experimental-claude-tag-2026-10-21"`

  - `"admin-ip-allowlist-2026-10-22"`

  - `"ce-claude-code-managed-settings-2026-10-06"`

  - `"ce-connectors-2026-09-16"`

  - `"ce-project-tags-2026-10-09"`

  - `"efs-2026-10-01"`

  - `"google-managed-data-controls-2026-09-01"`

  - `"mcp-client-2026-11-21"`

  - `"platform-efs-attestation-2026-11-05"`

  - `"resumption-2026-10-08"`

  - `"thinking-display-titles-2026-12-01"`

  - `"user-profiles-billing-2026-10-01"`

### Returns

- `BetaComplianceSettings object`

  - `type: "compliance_settings"`

    default: compliance_settings

  - `state: BetaComplianceSettingsState`

    Whether the Compliance API is enabled for this organization.

    - `BetaComplianceSettingsStateEnabled object`

      - `type: "enabled"`

        default: enabled

    - `BetaComplianceSettingsStateDisabled object`

      - `type: "disabled"`

        default: disabled

  - `access_transparency: optional BetaAccessTransparency`

    Read-only. Whether Access Transparency is on for the organization. Returned only when the request sends the `anthropic-beta: efs-2026-10-01` header and Access Transparency is available to the organization; otherwise omitted. If the status can't be read, getting Compliance Settings returns an error. An update still saves in that case, but its response reports `disabled` regardless of the real status, so get the settings again to check it.

    - `type: "disabled" or "enabled"`

      - `"disabled"`

      - `"enabled"`
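
Because `access_transparency` is optional, a client has three cases to handle: `enabled`, `disabled`, and omitted. A minimal sketch follows. The `get_access_transparency` name and the `omitted` label are hypothetical, and the `sed` pattern assumes `type` is the first key in the nested object; a JSON parser is more robust in production.

```bash
# Hypothetical helper: prints "enabled", "disabled", or "omitted".
get_access_transparency() {
  # The beta header is required for the field to be returned at all.
  # --fail makes curl exit non-zero on an HTTP error response.
  body=$(curl -sS --fail https://api.anthropic.com/v1/organizations/compliance_settings \
      -H 'anthropic-version: 2026-10-21' \
      -H 'anthropic-beta: efs-2026-10-01' \
      -H "Authorization: Bearer $ANTHROPIC_API_KEY") || return 1

  # Strip whitespace, then extract access_transparency.type.
  # Assumption: "type" is the first key inside the object.
  at_type=$(printf '%s' "$body" | tr -d ' \t\r\n' |
      sed -n 's/.*"access_transparency":{"type":"\([a-z]*\)".*/\1/p')

  # An empty match means the field was not in the response.
  echo "${at_type:-omitted}"
}
```

Keeping `omitted` separate from `disabled` avoids reporting the feature as off when it is simply not available to the organization.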

### Example

```bash
curl https://api.anthropic.com/v1/organizations/compliance_settings \
    -H 'anthropic-version: 2026-10-21' \
    -H 'anthropic-beta: efs-2026-10-01' \
    -H "Authorization: Bearer $ANTHROPIC_API_KEY"
```

#### Response (200)

```json
{
  "state": {
    "type": "enabled"
  },
  "type": "compliance_settings",
  "access_transparency": {
    "type": "disabled"
  }
}
```
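
The response contains several `type` keys, so a script has to select the one nested under `state`. A minimal sketch, assuming `type` is the first key in that object; the `compliance_state` name is hypothetical.

```bash
# Hypothetical helper: reads a response body on stdin and prints state.type.
# Assumption: "type" is the first key inside "state".
compliance_state() {
  tr -d ' \t\r\n' | sed -n 's/.*"state":{"type":"\([a-z]*\)".*/\1/p'
}

# Matching on the "state" key skips the other "type" values in the body.
state=$(printf '%s' '{"state": {"type": "enabled"}, "type": "compliance_settings"}' | compliance_state)
echo "$state"  # prints "enabled"
```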

### Example (Claude Platform on AWS)

```bash
curl https://aws-external-anthropic.$AWS_REGION.api.aws/v1/organizations/compliance_settings \
    -H 'anthropic-version: 2026-10-21' \
    --aws-sigv4 "aws:amz:$AWS_REGION:aws-external-anthropic" \
    --user "$AWS_ACCESS_KEY_ID:$AWS_SECRET_ACCESS_KEY" \
    -H "x-amz-security-token: $AWS_SESSION_TOKEN" \
    -H "anthropic-workspace-id: $ANTHROPIC_AWS_WORKSPACE_ID"
```

## Update Compliance Settings

**POST** `/v1/organizations/compliance_settings`

Update your organization's Compliance Settings.

Setting `state` to `enabled` turns on the Compliance API and begins
capturing organization activity events. Setting it to `disabled` turns
both off. Access Transparency events are an exception: they are still
captured while the Compliance API is disabled, and the Compliance API
activity feed returns them once the API is enabled again. `state` reflects
only whether the Compliance API is enabled.

A request that sets `state` to its current value succeeds and leaves the
resource unchanged. Automated provisioning never disables Compliance
Settings.
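
Since repeating the same update leaves the resource unchanged, a script can
retry it without reading the current state first. A minimal sketch, where the
`ensure_compliance_enabled` name and the retry count of 3 are illustrative
assumptions:

```bash
# Hypothetical helper: safe to run repeatedly, because setting "enabled"
# on an already enabled organization succeeds without changing anything.
ensure_compliance_enabled() {
  # --retry re-sends the request on transient failures (assumed count: 3).
  # --fail makes curl exit non-zero on an HTTP error response.
  curl -sS --fail --retry 3 https://api.anthropic.com/v1/organizations/compliance_settings \
      -H 'Content-Type: application/json' \
      -H 'anthropic-version: 2026-10-21' \
      -H "Authorization: Bearer $ANTHROPIC_API_KEY" \
      -d '{"state": {"type": "enabled"}}'
}
```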

A `disabled` request that would turn the Compliance API off can be refused
with a 400 error (`error_code` `compliance_api_in_use`) if the organization
has a feature that requires it. The error message says which feature.
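
One way to detect that refusal is to capture both the HTTP status and the
body. In this sketch, the `disable_compliance` name, its output strings, and
its exit codes are hypothetical choices, not part of the API.

```bash
# Hypothetical helper. Exit codes (assumed): 0 = success, 2 = refused, 1 = other error.
disable_compliance() {
  # -w appends the HTTP status on its own line after the response body.
  response=$(curl -sS -w '\n%{http_code}' https://api.anthropic.com/v1/organizations/compliance_settings \
      -H 'Content-Type: application/json' \
      -H 'anthropic-version: 2026-10-21' \
      -H "Authorization: Bearer $ANTHROPIC_API_KEY" \
      -d '{"state": {"type": "disabled"}}') || return 1

  code=$(printf '%s\n' "$response" | tail -n 1)  # last line: status code
  body=$(printf '%s\n' "$response" | sed '$d')   # everything else: body

  case "$code:$body" in
    200:*)
      echo "ok" ;;
    400:*compliance_api_in_use*)
      # The error message in the body names the feature that needs the API.
      echo "refused: $body"
      return 2 ;;
    *)
      echo "error $code: $body"
      return 1 ;;
  esac
}
```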

### Headers

- `"anthropic-version": optional string`

  The version of the Claude API you want to use.

  For details and the version history, see [versioning](https://platform.claude.com/docs/en/api/versioning?sdk=http).

- `"anthropic-beta": optional array of AnthropicBeta`

  Send `efs-2026-10-01` in this header to use this endpoint's beta features: additional parameters, accepted values, and response fields.

  - `string`

  - `"computer-use-2024-10-22"`

  - `"computer-use-2025-01-24"`

  - `"output-128k-2025-02-19"`

  - `"mcp-client-2025-04-04"`

  - `"mcp-client-2025-11-20"`

  - `"dev-full-thinking-2025-05-14"`

  - `"interleaved-thinking-2025-05-14"`

  - `"code-execution-2025-05-22"`

  - `"context-1m-2025-08-07"`

  - `"context-management-2025-06-27"`

  - `"model-context-window-exceeded-2025-08-26"`

  - `"fast-mode-2026-02-01"`

  - `"output-300k-2026-03-24"`

  - `"user-profiles-2026-03-24"`

  - `"user-profiles-2026-08-18"`

  - `"user-profiles-2026-09-04"`

  - `"advisor-tool-2026-03-01"`

  - `"managed-agents-2026-04-01"`

  - `"dreaming-2026-04-21"`

  - `"thinking-token-count-2026-05-13"`

  - `"server-side-fallback-2026-06-01"`

  - `"server-side-fallback-2026-07-01"`

  - `"fallback-credit-2026-06-01"`

  - `"fallback-credit-2026-07-01"`

  - `"agent-memory-2026-07-22"`

  - `"mid-conversation-tool-changes-2026-07-01"`

  - `"compact-2026-01-12"`

  - `"computer-use-2025-11-24"`

  - `"mcp-tunnels-2026-06-22"`

  - `"structured-outputs-2025-11-13"`

  - `"task-budgets-2026-03-13"`

  - `"thinking-display-updates-2026-08-18"`

  - `"mid-conversation-output-config-2026-07-01"`

  - `"thinking-binding-controls-2026-08-01"`

  - `"mid-conversation-system-clear-at-2026-08-21"`

  - `"compact-2026-09-04"`

  - `"inline-tools-2026-09-15"`

  - `"mcp-client-2026-09-15"`

  - `"ce-plugins-2026-09-01"`

  - `"spend-limit-reads-2026-09-26"`

  - `"telemetry-destinations-2026-08-11"`

  - `"webhooks-2026-10-07"`

  - `"admin-user-sign-out-2026-10-08"`

  - `"message-threads-2026-08-12"`

  - `"analytics-usage-cost-2026-08-24"`

  - `"experimental-claude-tag-2026-10-21"`

  - `"admin-ip-allowlist-2026-10-22"`

  - `"ce-claude-code-managed-settings-2026-10-06"`

  - `"ce-connectors-2026-09-16"`

  - `"ce-project-tags-2026-10-09"`

  - `"efs-2026-10-01"`

  - `"google-managed-data-controls-2026-09-01"`

  - `"mcp-client-2026-11-21"`

  - `"platform-efs-attestation-2026-11-05"`

  - `"resumption-2026-10-08"`

  - `"thinking-display-titles-2026-12-01"`

  - `"user-profiles-billing-2026-10-01"`

### Body parameters

- `state: BetaComplianceSettingsStateParam`

  Desired state. Accepts the string shorthand `"enabled"` or `"disabled"` in place of the object form; the response always returns the canonical object form.

  - `BetaComplianceSettingsStateEnabledParam object`

    - `type: "enabled"`

  - `BetaComplianceSettingsStateDisabledParam object`

    - `type: "disabled"`
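
With the shorthand, `{"state": "enabled"}` stands in for `{"state": {"type": "enabled"}}`. A minimal sketch that sends the shorthand form; the `set_compliance_state` name and its client-side validation are hypothetical additions.

```bash
# Hypothetical helper: sends the string shorthand for "state".
set_compliance_state() {
  # Reject anything other than the two documented values before sending.
  case "$1" in
    enabled|disabled) ;;
    *) echo "state must be enabled or disabled" >&2; return 1 ;;
  esac

  # The response still uses the object form, e.g. "state": {"type": "enabled"}.
  curl -sS --fail https://api.anthropic.com/v1/organizations/compliance_settings \
      -H 'Content-Type: application/json' \
      -H 'anthropic-version: 2026-10-21' \
      -H "Authorization: Bearer $ANTHROPIC_API_KEY" \
      -d "{\"state\": \"$1\"}"
}
```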

### Returns

- `BetaComplianceSettings object`

  - `type: "compliance_settings"`

    default: compliance_settings

  - `state: BetaComplianceSettingsState`

    Whether the Compliance API is enabled for this organization.

    - `BetaComplianceSettingsStateEnabled object`

      - `type: "enabled"`

        default: enabled

    - `BetaComplianceSettingsStateDisabled object`

      - `type: "disabled"`

        default: disabled

  - `access_transparency: optional BetaAccessTransparency`

    Read-only. Whether Access Transparency is on for the organization. Returned only when the request sends the `anthropic-beta: efs-2026-10-01` header and Access Transparency is available to the organization; otherwise omitted. If the status can't be read, getting Compliance Settings returns an error. An update still saves in that case, but its response reports `disabled` regardless of the real status, so get the settings again to check it.

    - `type: "disabled" or "enabled"`

      - `"disabled"`

      - `"enabled"`
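
Because an update response can report `access_transparency` as `disabled` when the status was unreadable, one option is to discard that response and read the settings again. A minimal sketch, where the `update_then_verify` name is hypothetical:

```bash
# Hypothetical helper: updates the state, then prints a fresh GET response.
#   $1: "enabled" or "disabled"
update_then_verify() {
  url=https://api.anthropic.com/v1/organizations/compliance_settings

  # Discard the update response: its access_transparency value may be inaccurate.
  curl -sS --fail "$url" \
      -H 'Content-Type: application/json' \
      -H 'anthropic-version: 2026-10-21' \
      -H 'anthropic-beta: efs-2026-10-01' \
      -H "Authorization: Bearer $ANTHROPIC_API_KEY" \
      -d "{\"state\": {\"type\": \"$1\"}}" >/dev/null || return 1

  # The GET returns an error if the status can't be read, so a success is reliable.
  curl -sS --fail "$url" \
      -H 'anthropic-version: 2026-10-21' \
      -H 'anthropic-beta: efs-2026-10-01' \
      -H "Authorization: Bearer $ANTHROPIC_API_KEY"
}
```

If the second call fails, the update has already been saved; only the verification needs to be repeated.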

### Errors

Any method can also return the general [HTTP errors](https://platform.claude.com/docs/en/api/errors?sdk=http).

Each code below is the value of `error.details.error_code` in the response body.

- `compliance_api_in_use` (HTTP status 400)

  The Compliance API can't be disabled because the organization has a feature that requires it. The error message says which feature. For help, contact Anthropic support.

- `sandbox_egress_restricted` (HTTP status 403)

  The request came from a Claude sandbox with restricted network access, which is not allowed to make this request. Send it from outside the sandbox, or from a sandbox with unrestricted network access.
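
A client can branch on `error.details.error_code` to suggest a next step. In this sketch, the `explain_error` name and its messages are hypothetical, and the sample body shows only the `error.details.error_code` path rather than a full error response.

```bash
# Hypothetical helper: reads an error body on stdin and prints a next step.
explain_error() {
  # Strip whitespace, then extract the error_code value (empty if absent).
  error_code=$(tr -d ' \t\r\n' | sed -n 's/.*"error_code":"\([a-z_]*\)".*/\1/p')

  case "$error_code" in
    compliance_api_in_use)
      echo "a feature requires the Compliance API" ;;
    sandbox_egress_restricted)
      echo "send the request from outside the restricted sandbox" ;;
    *)
      echo "see the general HTTP errors" ;;
  esac
}

# Abbreviated, illustrative body.
echo '{"error": {"details": {"error_code": "compliance_api_in_use"}}}' | explain_error
# prints "a feature requires the Compliance API"
```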

### Example

```bash
curl https://api.anthropic.com/v1/organizations/compliance_settings \
    -H 'Content-Type: application/json' \
    -H 'anthropic-version: 2026-10-21' \
    -H 'anthropic-beta: efs-2026-10-01' \
    -H "Authorization: Bearer $ANTHROPIC_API_KEY" \
    -d '{
          "state": {
            "type": "enabled"
          }
        }'
```

#### Response (200)

```json
{
  "state": {
    "type": "enabled"
  },
  "type": "compliance_settings",
  "access_transparency": {
    "type": "disabled"
  }
}
```

### Example (Claude Platform on AWS)

```bash
curl https://aws-external-anthropic.$AWS_REGION.api.aws/v1/organizations/compliance_settings \
    -H 'Content-Type: application/json' \
    -H 'anthropic-version: 2026-10-21' \
    --aws-sigv4 "aws:amz:$AWS_REGION:aws-external-anthropic" \
    --user "$AWS_ACCESS_KEY_ID:$AWS_SECRET_ACCESS_KEY" \
    -H "x-amz-security-token: $AWS_SESSION_TOKEN" \
    -H "anthropic-workspace-id: $ANTHROPIC_AWS_WORKSPACE_ID" \
    -d '{
          "state": {
            "type": "enabled"
          }
        }'
```

## Domain types

### Beta Access Transparency

- `BetaAccessTransparency object`

  Whether Access Transparency is on. Read-only.

  - `type: "disabled" or "enabled"`

    - `"disabled"`

    - `"enabled"`

### Beta Compliance Settings

- `BetaComplianceSettings object`

  - `type: "compliance_settings"`

    default: compliance_settings

  - `state: BetaComplianceSettingsState`

    Whether the Compliance API is enabled for this organization.

    - `BetaComplianceSettingsStateEnabled object`

      - `type: "enabled"`

        default: enabled

    - `BetaComplianceSettingsStateDisabled object`

      - `type: "disabled"`

        default: disabled

  - `access_transparency: optional BetaAccessTransparency`

    Read-only. Whether Access Transparency is on for the organization. Returned only when the request sends the `anthropic-beta: efs-2026-10-01` header and Access Transparency is available to the organization; otherwise omitted. If the status can't be read, getting Compliance Settings returns an error. An update still saves in that case, but its response reports `disabled` regardless of the real status, so get the settings again to check it.

    - `type: "disabled" or "enabled"`

      - `"disabled"`

      - `"enabled"`

### Beta Compliance Settings State

- `BetaComplianceSettingsState = BetaComplianceSettingsStateEnabled or BetaComplianceSettingsStateDisabled`

  - `BetaComplianceSettingsStateEnabled object`

    - `type: "enabled"`

      default: enabled

  - `BetaComplianceSettingsStateDisabled object`

    - `type: "disabled"`

      default: disabled

### Beta Compliance Settings State Disabled

- `BetaComplianceSettingsStateDisabled object`

  - `type: "disabled"`

    default: disabled

### Beta Compliance Settings State Disabled Param

- `BetaComplianceSettingsStateDisabledParam object`

  - `type: "disabled"`

### Beta Compliance Settings State Enabled

- `BetaComplianceSettingsStateEnabled object`

  - `type: "enabled"`

    default: enabled

### Beta Compliance Settings State Enabled Param

- `BetaComplianceSettingsStateEnabledParam object`

  - `type: "enabled"`

### Beta Compliance Settings State Param

- `BetaComplianceSettingsStateParam = BetaComplianceSettingsStateEnabledParam or BetaComplianceSettingsStateDisabledParam`

  - `BetaComplianceSettingsStateEnabledParam object`

    - `type: "enabled"`

  - `BetaComplianceSettingsStateDisabledParam object`

    - `type: "disabled"`