---
title: Configuration
url: https://platform.claude.com/docs/en/api/beta/organization/claude_code/managed_settings/configuration
---

# Configuration

## Get Claude Code Managed Settings Configuration

**GET** `/v1/organizations/claude_code/managed_settings/configuration`

Retrieve the organization's Claude Code managed settings mode and RBAC Group order.

**Accepted credentials:** an organization-level Admin API key with the `read:claude_code_managed_settings` scope.

Every request must include the beta header `anthropic-beta: ce-claude-code-managed-settings-2026-10-06`. A request without it, or from an organization not enabled for this beta, returns `404`. The Claude Code Managed Settings API is in beta and is available to Claude Enterprise organizations only.
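
A minimal sketch of a read that separates the `404` case from other failures. The function name `get_configuration` and its messages are hypothetical; the URL and headers are the ones used elsewhere on this page.

```bash
# Hypothetical helper: print the configuration, or explain why the read failed.
get_configuration() {
  # -w appends the HTTP status code as the last line of output.
  response=$(curl -sS -w '\n%{http_code}' \
      https://api.anthropic.com/v1/organizations/claude_code/managed_settings/configuration \
      -H 'anthropic-version: 2026-10-21' \
      -H 'anthropic-beta: ce-claude-code-managed-settings-2026-10-06' \
      -H "Authorization: Bearer $ANTHROPIC_API_KEY")
  code=$(printf '%s\n' "$response" | tail -n 1)
  case "$code" in
    200)
      # Drop the status line and print only the body.
      printf '%s\n' "$response" | sed '$d' ;;
    404)
      echo "404: check that the organization is enabled for this beta" >&2
      return 1 ;;
    *)
      echo "unexpected status $code" >&2
      return 1 ;;
  esac
}
```

Because the helper always sends the beta header, a `404` most likely points to the organization's beta access rather than to the request.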

### Headers

- `"anthropic-version": optional string`

  The version of the Claude API you want to use.

  Read more about [versioning and our version history](https://platform.claude.com/docs/en/api/versioning?sdk=http).

- `"anthropic-beta": array of AnthropicBeta`

  This endpoint is in beta: requests must send `ce-claude-code-managed-settings-2026-10-06` in this header.

  - `string`

  - `"computer-use-2024-10-22"`

  - `"computer-use-2025-01-24"`

  - `"output-128k-2025-02-19"`

  - `"mcp-client-2025-04-04"`

  - `"mcp-client-2025-11-20"`

  - `"dev-full-thinking-2025-05-14"`

  - `"interleaved-thinking-2025-05-14"`

  - `"code-execution-2025-05-22"`

  - `"context-1m-2025-08-07"`

  - `"context-management-2025-06-27"`

  - `"model-context-window-exceeded-2025-08-26"`

  - `"fast-mode-2026-02-01"`

  - `"output-300k-2026-03-24"`

  - `"user-profiles-2026-03-24"`

  - `"user-profiles-2026-08-18"`

  - `"user-profiles-2026-09-04"`

  - `"advisor-tool-2026-03-01"`

  - `"managed-agents-2026-04-01"`

  - `"dreaming-2026-04-21"`

  - `"thinking-token-count-2026-05-13"`

  - `"server-side-fallback-2026-06-01"`

  - `"server-side-fallback-2026-07-01"`

  - `"fallback-credit-2026-06-01"`

  - `"fallback-credit-2026-07-01"`

  - `"agent-memory-2026-07-22"`

  - `"mid-conversation-tool-changes-2026-07-01"`

  - `"compact-2026-01-12"`

  - `"computer-use-2025-11-24"`

  - `"mcp-tunnels-2026-06-22"`

  - `"structured-outputs-2025-11-13"`

  - `"task-budgets-2026-03-13"`

  - `"thinking-display-updates-2026-08-18"`

  - `"mid-conversation-output-config-2026-07-01"`

  - `"thinking-binding-controls-2026-08-01"`

  - `"mid-conversation-system-clear-at-2026-08-21"`

  - `"compact-2026-09-04"`

  - `"inline-tools-2026-09-15"`

  - `"mcp-client-2026-09-15"`

  - `"ce-plugins-2026-09-01"`

  - `"spend-limit-reads-2026-09-26"`

  - `"telemetry-destinations-2026-08-11"`

  - `"webhooks-2026-10-07"`

  - `"admin-user-sign-out-2026-10-08"`

  - `"message-threads-2026-08-12"`

  - `"analytics-usage-cost-2026-08-24"`

  - `"experimental-claude-tag-2026-10-21"`

  - `"admin-ip-allowlist-2026-10-22"`

  - `"ce-claude-code-managed-settings-2026-10-06"`

  - `"ce-connectors-2026-09-16"`

  - `"ce-project-tags-2026-10-09"`

  - `"efs-2026-10-01"`

  - `"google-managed-data-controls-2026-09-01"`

  - `"mcp-client-2026-11-21"`

  - `"platform-efs-attestation-2026-11-05"`

  - `"resumption-2026-10-08"`

  - `"thinking-display-titles-2026-12-01"`

  - `"user-profiles-billing-2026-10-01"`

### Returns

- `BetaClaudeCodeManagedSettingsConfiguration object`

  - `type: "claude_code_managed_settings_configuration"`

    Always `claude_code_managed_settings_configuration`.

    default: claude_code_managed_settings_configuration

  - `mode: BetaClaudeCodeManagedSettingsMode`

    How the organization serves managed settings. In `organization` mode, every member receives the organization settings, which are set in claude.ai. In `rbac_groups` mode, each member receives the settings of the first RBAC Group in `rbac_group_order` that they belong to. A member in none of the listed groups receives the default settings, or no settings if no default is set.

    - `BetaClaudeCodeManagedSettingsOrganizationMode object`

      - `type: "organization"`

        Always `organization`.

        default: organization

    - `BetaClaudeCodeManagedSettingsRBACGroupsMode object`

      - `type: "rbac_groups"`

        Always `rbac_groups`.

        default: rbac_groups

  - `mode_updated_at: string or null`

    When the mode last changed, in RFC 3339 format, or `null` if it never has.

    format: date-time

  - `rbac_group_order: array of string`

    The IDs of all RBAC Groups that have settings, including deleted groups, ordered from highest to lowest precedence.

  - `rbac_group_order_version: string`

    An opaque version identifier for `rbac_group_order` that changes whenever the order changes. Send it back when you submit a new order.
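
The rule that `mode` and `rbac_group_order` describe can be sketched locally as follows. This is an illustration of the documented precedence, not the server's implementation. The function name, its arguments, and the group IDs are hypothetical, and group IDs are assumed to contain no spaces.

```bash
# Hypothetical helper: print which settings a member receives.
# Usage: resolve_settings MODE HAS_DEFAULT MEMBER_GROUPS ORDERED_GROUP_ID...
resolve_settings() {
  mode=$1 has_default=$2 member_groups=$3
  shift 3
  if [ "$mode" = organization ]; then
    echo organization
    return
  fi
  # Walk the order from highest precedence; the first match wins.
  for group in "$@"; do
    # Assumption: MEMBER_GROUPS is a space-separated list of IDs.
    case " $member_groups " in
      *" $group "*) echo "$group"; return ;;
    esac
  done
  # No listed group matched: fall back to the default, if one is set.
  if [ "$has_default" = yes ]; then echo default; else echo none; fi
}

resolve_settings rbac_groups yes 'group_b group_c' group_a group_c group_b  # prints group_c
resolve_settings rbac_groups no 'group_z' group_a group_b                   # prints none
```

In the first call the member belongs to both `group_b` and `group_c`, and `group_c` wins because it comes earlier in the order.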

### Example

```bash
curl https://api.anthropic.com/v1/organizations/claude_code/managed_settings/configuration \
    -H 'anthropic-version: 2026-10-21' \
    -H 'anthropic-beta: ce-claude-code-managed-settings-2026-10-06' \
    -H "Authorization: Bearer $ANTHROPIC_API_KEY"
```

#### Response (200)

```json
{
  "mode": {
    "type": "organization"
  },
  "mode_updated_at": "2019-12-27T18:11:19.117Z",
  "rbac_group_order": [
    "rbac_group_012rppKaSVsmTo6NqRDXQXNF"
  ],
  "rbac_group_order_version": "rbac_group_order_version",
  "type": "claude_code_managed_settings_configuration"
}
```

## Update Claude Code Managed Settings Configuration

**POST** `/v1/organizations/claude_code/managed_settings/configuration`

Change the organization's Claude Code managed settings mode, the RBAC Group order, or both, in one atomic write.

To change the order, send `rbac_group_order` with the `rbac_group_order_version` from the read that the change is based on. If the order has changed since that read, the request returns `409`: read the configuration again and retry. To switch modes only if the order has not changed, send the current `rbac_group_order` and `rbac_group_order_version` with the new `mode`.
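
A minimal sketch of this read, modify, and retry loop, which moves one group to the highest precedence. The helpers `call_api` and `promote_group` and the limit of three attempts are hypothetical. The `sed` extraction assumes that IDs and versions contain no quotes, brackets, or commas, and the target group is assumed to have settings already; a JSON parser such as `jq` is sturdier.

```bash
url=https://api.anthropic.com/v1/organizations/claude_code/managed_settings/configuration

# Hypothetical helper: print the response body, then the status code as the last line.
call_api() {
  curl -sS -w '\n%{http_code}' "$url" \
      -H 'Content-Type: application/json' \
      -H 'anthropic-version: 2026-10-21' \
      -H 'anthropic-beta: ce-claude-code-managed-settings-2026-10-06' \
      -H "Authorization: Bearer $ANTHROPIC_API_KEY" \
      "$@"
}

# Hypothetical helper: move one RBAC Group to the front of the order.
promote_group() {
  target=$1
  for attempt in 1 2 3; do # assumption: three attempts is enough
    result=$(call_api)
    [ "$(printf '%s\n' "$result" | tail -n 1)" = 200 ] || return 1
    config=$(printf '%s\n' "$result" | tr -d '\n')

    # Assumption: values contain no quotes, brackets, or commas.
    version=$(printf '%s\n' "$config" |
      sed -n 's/.*"rbac_group_order_version" *: *"\([^"]*\)".*/\1/p')
    others=$(printf '%s\n' "$config" |
      sed -n 's/.*"rbac_group_order" *: *\[\([^]]*\)\].*/\1/p' |
      tr -d ' "' | tr ',' '\n' | grep -vxF "$target" || true)

    # Rebuild the full order from this read, with the target first.
    order="\"$target\""
    for id in $others; do order="$order,\"$id\""; done

    code=$(call_api -d "{\"rbac_group_order\":[$order],\"rbac_group_order_version\":\"$version\"}" |
      tail -n 1)
    case "$code" in
      200) return 0 ;;
      409) echo "order changed on attempt $attempt" >&2 ;;
      *) echo "unexpected status $code" >&2; return 1 ;;
    esac
  done
  return 1
}
```

Each attempt rebuilds the order from a fresh read. Resending an old order with a new version could undo the change that caused the `409`.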

If the organization has no RBAC Group settings and no default settings, a switch to `rbac_groups` mode copies the organization settings into a new default in the same write, so members keep the settings they had. The copy does not follow later changes to the organization settings. If the organization settings cannot be copied, the request returns `400` and changes nothing. If they cannot be read, are over 1 MiB, or are not valid, set the default settings first to avoid the copy.
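
The copy rule reduces to three cases, sketched here as a local decision function. The function name, its arguments, and its output strings are hypothetical, and it ignores other failures such as authentication errors.

```bash
# Hypothetical helper: predict the result of a switch to rbac_groups mode.
# Usage: switch_outcome GROUPS_WITH_SETTINGS HAS_DEFAULT ORG_SETTINGS_COPYABLE
switch_outcome() {
  if [ "$1" -gt 0 ] || [ "$2" = yes ]; then
    # Group settings or a default already exist, so nothing is copied.
    echo 'switch without copy'
  elif [ "$3" = yes ]; then
    echo 'switch and copy into a new default'
  else
    # The copy is required but fails, so the whole write is rejected.
    echo '400, nothing changed'
  fi
}

switch_outcome 0 no no   # prints 400, nothing changed
switch_outcome 0 yes no  # prints switch without copy
```

The two calls differ only in whether a default exists, which is why setting the default first avoids a failing copy.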

After a switch to `rbac_groups` mode, a member in no listed RBAC Group receives the default settings, or no settings if no default is set. That member does not fall back to the organization settings.

**Accepted credentials:** an organization-level Admin API key with the `write:claude_code_managed_settings` scope.

Every request must include the beta header `anthropic-beta: ce-claude-code-managed-settings-2026-10-06`. A request without it, or from an organization not enabled for this beta, returns `404`. The Claude Code Managed Settings API is in beta and is available to Claude Enterprise organizations only.

A write that returns `503` may still have been applied. Retrying it is safe.
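
A minimal sketch of a mode change that retries on `503`. The function name `set_mode`, the three attempts, and the doubling delay are assumptions, not values the API prescribes.

```bash
# Hypothetical helper: set the mode, retry on 503, and print the final status code.
set_mode() {
  mode=$1 delay=1 # assumption: start with a 1 second delay
  for attempt in 1 2 3; do
    code=$(curl -sS -o /dev/null -w '%{http_code}' \
        https://api.anthropic.com/v1/organizations/claude_code/managed_settings/configuration \
        -H 'Content-Type: application/json' \
        -H 'anthropic-version: 2026-10-21' \
        -H 'anthropic-beta: ce-claude-code-managed-settings-2026-10-06' \
        -H "Authorization: Bearer $ANTHROPIC_API_KEY" \
        -d "{\"mode\":{\"type\":\"$mode\"}}")
    # Stop on any status other than 503, or after the last attempt.
    if [ "$code" != 503 ] || [ "$attempt" -eq 3 ]; then break; fi
    sleep "$delay"
    delay=$((delay * 2))
  done
  echo "$code"
}
```

If a retried write also carries `rbac_group_order`, the first attempt may already have changed the version, so the retry could plausibly return `409`. A fresh read then shows whether the order was applied.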

### Headers

- `"anthropic-version": optional string`

  The version of the Claude API you want to use.

  Read more about [versioning and our version history](https://platform.claude.com/docs/en/api/versioning?sdk=http).

- `"anthropic-beta": array of AnthropicBeta`

  This endpoint is in beta: requests must send `ce-claude-code-managed-settings-2026-10-06` in this header.

  - `string`

  - `"computer-use-2024-10-22"`

  - `"computer-use-2025-01-24"`

  - `"output-128k-2025-02-19"`

  - `"mcp-client-2025-04-04"`

  - `"mcp-client-2025-11-20"`

  - `"dev-full-thinking-2025-05-14"`

  - `"interleaved-thinking-2025-05-14"`

  - `"code-execution-2025-05-22"`

  - `"context-1m-2025-08-07"`

  - `"context-management-2025-06-27"`

  - `"model-context-window-exceeded-2025-08-26"`

  - `"fast-mode-2026-02-01"`

  - `"output-300k-2026-03-24"`

  - `"user-profiles-2026-03-24"`

  - `"user-profiles-2026-08-18"`

  - `"user-profiles-2026-09-04"`

  - `"advisor-tool-2026-03-01"`

  - `"managed-agents-2026-04-01"`

  - `"dreaming-2026-04-21"`

  - `"thinking-token-count-2026-05-13"`

  - `"server-side-fallback-2026-06-01"`

  - `"server-side-fallback-2026-07-01"`

  - `"fallback-credit-2026-06-01"`

  - `"fallback-credit-2026-07-01"`

  - `"agent-memory-2026-07-22"`

  - `"mid-conversation-tool-changes-2026-07-01"`

  - `"compact-2026-01-12"`

  - `"computer-use-2025-11-24"`

  - `"mcp-tunnels-2026-06-22"`

  - `"structured-outputs-2025-11-13"`

  - `"task-budgets-2026-03-13"`

  - `"thinking-display-updates-2026-08-18"`

  - `"mid-conversation-output-config-2026-07-01"`

  - `"thinking-binding-controls-2026-08-01"`

  - `"mid-conversation-system-clear-at-2026-08-21"`

  - `"compact-2026-09-04"`

  - `"inline-tools-2026-09-15"`

  - `"mcp-client-2026-09-15"`

  - `"ce-plugins-2026-09-01"`

  - `"spend-limit-reads-2026-09-26"`

  - `"telemetry-destinations-2026-08-11"`

  - `"webhooks-2026-10-07"`

  - `"admin-user-sign-out-2026-10-08"`

  - `"message-threads-2026-08-12"`

  - `"analytics-usage-cost-2026-08-24"`

  - `"experimental-claude-tag-2026-10-21"`

  - `"admin-ip-allowlist-2026-10-22"`

  - `"ce-claude-code-managed-settings-2026-10-06"`

  - `"ce-connectors-2026-09-16"`

  - `"ce-project-tags-2026-10-09"`

  - `"efs-2026-10-01"`

  - `"google-managed-data-controls-2026-09-01"`

  - `"mcp-client-2026-11-21"`

  - `"platform-efs-attestation-2026-11-05"`

  - `"resumption-2026-10-08"`

  - `"thinking-display-titles-2026-12-01"`

  - `"user-profiles-billing-2026-10-01"`

### Body parameters

- `mode: optional BetaClaudeCodeManagedSettingsModeParam`

  The new mode, as an object such as `{"type": "rbac_groups"}`.

  - `BetaClaudeCodeManagedSettingsOrganizationModeParam object`

    - `type: "organization"`

  - `BetaClaudeCodeManagedSettingsRBACGroupsModeParam object`

    - `type: "rbac_groups"`

- `rbac_group_order: optional array of string`

  Every RBAC Group that has settings, each listed once, in the new order, highest precedence first. Requires `rbac_group_order_version`.

- `rbac_group_order_version: optional string`

  The `rbac_group_order_version` from the read this change is based on. Requires `rbac_group_order`.
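
A minimal sketch of a body builder that keeps `rbac_group_order` and `rbac_group_order_version` together. The function name, the version `v1`, and the group IDs are hypothetical, and the values are assumed to need no JSON escaping.

```bash
# Hypothetical helper: print a request body. Pass '' to omit MODE or VERSION.
# Usage: build_body MODE VERSION [GROUP_ID...]
build_body() {
  mode=$1 version=$2
  shift 2
  fields=''
  # Assumption: values need no JSON escaping.
  if [ -n "$mode" ]; then fields="\"mode\":{\"type\":\"$mode\"}"; fi
  if [ -n "$version" ]; then
    # A version is always sent together with the order.
    order=''
    for id in "$@"; do order="$order${order:+,}\"$id\""; done
    fields="$fields${fields:+,}\"rbac_group_order\":[$order],\"rbac_group_order_version\":\"$version\""
  elif [ $# -gt 0 ]; then
    echo 'rbac_group_order requires rbac_group_order_version' >&2
    return 1
  fi
  printf '{%s}\n' "$fields"
}

# Unconditional mode switch.
build_body rbac_groups ''
# Mode switch guarded by the current order and version.
build_body rbac_groups v1 group_a group_b
```

The first call prints `{"mode":{"type":"rbac_groups"}}`. The second adds the order and version, so the switch applies only if the order has not changed since it was read.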

### Returns

- `BetaClaudeCodeManagedSettingsConfiguration object`

  - `type: "claude_code_managed_settings_configuration"`

    Always `claude_code_managed_settings_configuration`.

    default: claude_code_managed_settings_configuration

  - `mode: BetaClaudeCodeManagedSettingsMode`

    How the organization serves managed settings. In `organization` mode, every member receives the organization settings, which are set in claude.ai. In `rbac_groups` mode, each member receives the settings of the first RBAC Group in `rbac_group_order` that they belong to. A member in none of the listed groups receives the default settings, or no settings if no default is set.

    - `BetaClaudeCodeManagedSettingsOrganizationMode object`

      - `type: "organization"`

        Always `organization`.

        default: organization

    - `BetaClaudeCodeManagedSettingsRBACGroupsMode object`

      - `type: "rbac_groups"`

        Always `rbac_groups`.

        default: rbac_groups

  - `mode_updated_at: string or null`

    When the mode last changed, in RFC 3339 format, or `null` if it never has.

    format: date-time

  - `rbac_group_order: array of string`

    The IDs of all RBAC Groups that have settings, including deleted groups, ordered from highest to lowest precedence.

  - `rbac_group_order_version: string`

    An opaque version identifier for `rbac_group_order` that changes whenever the order changes. Send it back when you submit a new order.

### Errors

Any method can also return the general [HTTP errors](https://platform.claude.com/docs/en/api/errors?sdk=http).

Each code below is the value of `error.details.error_code` in the response body.

- `cmek_key_disabled` (HTTP status 400)

  The workspace's customer-managed encryption key is disabled or revoked. Re-enable the key, then retry.

- `request_body_timeout` (HTTP status 400)

  The request body did not finish arriving in time, so nothing was done. Send a smaller body, or send it over a faster connection.

- `settings_document_limit_exceeded` (HTTP status 400)

  The organization has reached its limit of settings documents, counting unused ones. An owner can remove unused documents in claude.ai. Deleting a group's settings or clearing the default settings also frees a document, if nothing else uses it. None of these works once the organization has also reached its settings history limit.

- `settings_history_limit_exceeded` (HTTP status 400)

  The organization has reached its settings history limit, a cap on stored versions of its settings documents. Nothing in the API or claude.ai lowers the count, so contact support. Creating or deleting group settings, creating or clearing the default settings, and reordering are refused. Changing the mode still works, unless it would copy the organization settings into a new default.

- `sandbox_egress_restricted` (HTTP status 403)

  The request came from a Claude sandbox with restricted network access, which is not allowed to make this request. Send it from outside the sandbox, or from a sandbox with unrestricted network access.
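
The codes above can be mapped to a next step, as in this sketch. The function name and its messages are hypothetical, the sample body is trimmed to the `error.details.error_code` path, and the `sed` extraction assumes `error_code` appears once with its value on the same line.

```bash
# Hypothetical helper: read an error body on stdin and print a next step.
next_step() {
  # Assumption: "error_code" appears once, on the same line as its value.
  code=$(sed -n 's/.*"error_code" *: *"\([^"]*\)".*/\1/p')
  case "$code" in
    cmek_key_disabled) echo 're-enable the encryption key, then retry' ;;
    request_body_timeout) echo 'send a smaller body or use a faster connection' ;;
    settings_document_limit_exceeded) echo 'free a settings document' ;;
    settings_history_limit_exceeded) echo 'contact support' ;;
    sandbox_egress_restricted) echo 'send from outside the restricted sandbox' ;;
    *) echo 'see the general HTTP errors' ;;
  esac
}

echo '{"error":{"details":{"error_code":"cmek_key_disabled"}}}' | next_step
# prints re-enable the encryption key, then retry
```

Branching on the code rather than the status matters because four of these errors share HTTP status 400.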

### Example

```bash
curl https://api.anthropic.com/v1/organizations/claude_code/managed_settings/configuration \
    -H 'Content-Type: application/json' \
    -H 'anthropic-version: 2026-10-21' \
    -H 'anthropic-beta: ce-claude-code-managed-settings-2026-10-06' \
    -H "Authorization: Bearer $ANTHROPIC_API_KEY" \
    -d '{}'
```

#### Response (200)

```json
{
  "mode": {
    "type": "organization"
  },
  "mode_updated_at": "2019-12-27T18:11:19.117Z",
  "rbac_group_order": [
    "rbac_group_012rppKaSVsmTo6NqRDXQXNF"
  ],
  "rbac_group_order_version": "rbac_group_order_version",
  "type": "claude_code_managed_settings_configuration"
}
```

## Domain types

### Beta Claude Code Managed Settings Configuration

- `BetaClaudeCodeManagedSettingsConfiguration object`

  - `type: "claude_code_managed_settings_configuration"`

    Always `claude_code_managed_settings_configuration`.

    default: claude_code_managed_settings_configuration

  - `mode: BetaClaudeCodeManagedSettingsMode`

    How the organization serves managed settings. In `organization` mode, every member receives the organization settings, which are set in claude.ai. In `rbac_groups` mode, each member receives the settings of the first RBAC Group in `rbac_group_order` that they belong to. A member in none of the listed groups receives the default settings, or no settings if no default is set.

    - `BetaClaudeCodeManagedSettingsOrganizationMode object`

      - `type: "organization"`

        Always `organization`.

        default: organization

    - `BetaClaudeCodeManagedSettingsRBACGroupsMode object`

      - `type: "rbac_groups"`

        Always `rbac_groups`.

        default: rbac_groups

  - `mode_updated_at: string or null`

    When the mode last changed, in RFC 3339 format, or `null` if it never has.

    format: date-time

  - `rbac_group_order: array of string`

    The IDs of all RBAC Groups that have settings, including deleted groups, ordered from highest to lowest precedence.

  - `rbac_group_order_version: string`

    An opaque version identifier for `rbac_group_order` that changes whenever the order changes. Send it back when you submit a new order.

### Beta Claude Code Managed Settings Mode

- `BetaClaudeCodeManagedSettingsMode = BetaClaudeCodeManagedSettingsOrganizationMode or BetaClaudeCodeManagedSettingsRBACGroupsMode`

  - `BetaClaudeCodeManagedSettingsOrganizationMode object`

    - `type: "organization"`

      Always `organization`.

      default: organization

  - `BetaClaudeCodeManagedSettingsRBACGroupsMode object`

    - `type: "rbac_groups"`

      Always `rbac_groups`.

      default: rbac_groups

### Beta Claude Code Managed Settings Mode Param

- `BetaClaudeCodeManagedSettingsModeParam = BetaClaudeCodeManagedSettingsOrganizationModeParam or BetaClaudeCodeManagedSettingsRBACGroupsModeParam`

  - `BetaClaudeCodeManagedSettingsOrganizationModeParam object`

    - `type: "organization"`

  - `BetaClaudeCodeManagedSettingsRBACGroupsModeParam object`

    - `type: "rbac_groups"`

### Beta Claude Code Managed Settings Organization Mode

- `BetaClaudeCodeManagedSettingsOrganizationMode object`

  - `type: "organization"`

    Always `organization`.

    default: organization

### Beta Claude Code Managed Settings Organization Mode Param

- `BetaClaudeCodeManagedSettingsOrganizationModeParam object`

  - `type: "organization"`

### Beta Claude Code Managed Settings RBAC Groups Mode

- `BetaClaudeCodeManagedSettingsRBACGroupsMode object`

  - `type: "rbac_groups"`

    Always `rbac_groups`.

    default: rbac_groups

### Beta Claude Code Managed Settings RBAC Groups Mode Param

- `BetaClaudeCodeManagedSettingsRBACGroupsModeParam object`

  - `type: "rbac_groups"`