---
title: Connector Request Blocks
url: https://platform.claude.com/docs/en/api/beta/organization/connector_request_blocks
---

# Connector Request Blocks

## List Connector Request Blocks

**GET** `/v1/organizations/connector_request_blocks`

List the organization's Connector Request Blocks, most recently set first.

A Connector Request Block stops the organization's members from asking for one directory
connector in claude.ai. It has no ID of its own and is identified by
`directory_connector.id`. A block does not expire, can exist for a connector that nobody
asked for, and is independent of a Connector Request's `status`.

A block is set by any of the following:

- Calling the Set Connector Request Block endpoint.
- Denying a Connector Request with `block`.
- An owner declining the connector with a block in claude.ai.

A block is removed by any of the following:

- Calling the Delete Connector Request Block endpoint.
- Approving the connector's Connector Request.
- An owner enabling the connector in claude.ai.

**Accepted credentials:** an Admin API key with the `read:connectors` or `read:org_audit` scope, or a Compliance Access Key with the `read:compliance_org_data` scope. The `read:compliance_org_data` scope is accepted only while the Compliance API is enabled.

Every request must include the beta header `anthropic-beta: ce-connectors-2026-09-16`. A request without it returns `404`, exactly as if the endpoint did not exist. The Connectors API is in beta and is available to Claude Enterprise organizations only. It is not available to Claude Platform (Claude Console) organizations, or to organizations with HIPAA readiness enabled.
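
Because a missing beta header looks like a missing endpoint, it can help to set the headers in one place. The following is a minimal sketch of such a wrapper. The function name `connectors_api` is hypothetical; the base URL, header values, and `ANTHROPIC_API_KEY` variable are taken from the curl examples on this page.

```bash
# Hypothetical helper (not part of any official CLI): sends one request with
# the version, beta, and authorization headers used in this page's examples.
# Usage: connectors_api METHOD PATH [extra curl arguments...]
connectors_api() {
  local method="$1" api_path="$2"
  shift 2
  curl -sS -X "$method" "https://api.anthropic.com$api_path" \
    -H 'anthropic-version: 2026-10-21' \
    -H 'anthropic-beta: ce-connectors-2026-09-16' \
    -H "Authorization: Bearer ${ANTHROPIC_API_KEY:?is not set}" \
    "$@"
}
```

For example, `connectors_api GET /v1/organizations/connector_request_blocks` would request the first page of blocks.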

### Query parameters

- `limit: optional number`

  Page size; default 20, max 1000.

  default: 20, minimum: 1, maximum: 1000

- `organization_id: optional string`

  With a `read:compliance_org_data` or `read:org_audit` key created for all of a parent organization's linked organizations, selects a child organization of that parent to read instead of the organization the key was created in. Pass the organization's UUID or its `org_`-prefixed ID; any other value returns `400`. An organization that is not a child of the key's parent, or where the Connectors API is not available, returns `404`. Any other key may pass only its own organization's ID; a different organization's ID returns `404`. A key with no organization of its own must always pass `organization_id`.

- `page: optional string`

  Opaque cursor from a previous response's `next_page`.
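
The sketch below shows one way to pass `organization_id` and `limit` together, checking both locally before sending the request. The function name `list_org_blocks` is hypothetical, and the ID check is an assumption: it accepts the standard 8-4-4-4-12 UUID form or any value that starts with `org_`, and leaves the final validation to the server.

```bash
# Hypothetical helper: lists blocks for one organization.
# Usage: list_org_blocks ORGANIZATION_ID [LIMIT]
list_org_blocks() {
  local org_id="$1" limit="${2:-20}"
  # Assumption: a standard UUID, or any org_-prefixed string.
  local id_re='^(org_.+|[0-9a-fA-F]{8}(-[0-9a-fA-F]{4}){3}-[0-9a-fA-F]{12})$'

  if ! printf '%s\n' "$org_id" | grep -Eq "$id_re"; then
    echo "organization_id must be a UUID or an org_ ID" >&2
    return 2
  fi
  # Accepts integers from 1 to 1000, the documented range for limit.
  if ! printf '%s\n' "$limit" | grep -Eq '^([1-9][0-9]{0,2}|1000)$'; then
    echo "limit must be between 1 and 1000" >&2
    return 2
  fi

  # --get turns the --data-urlencode values into query parameters.
  curl -sS --get https://api.anthropic.com/v1/organizations/connector_request_blocks \
    --data-urlencode "organization_id=$org_id" \
    --data-urlencode "limit=$limit" \
    -H 'anthropic-version: 2026-10-21' \
    -H 'anthropic-beta: ce-connectors-2026-09-16' \
    -H "Authorization: Bearer $ANTHROPIC_API_KEY"
}
```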

### Headers

- `"anthropic-beta": array of AnthropicBeta`

  This endpoint is in beta: requests must send `ce-connectors-2026-09-16` in this header.

  - `string`

  - `"computer-use-2024-10-22"`

  - `"computer-use-2025-01-24"`

  - `"output-128k-2025-02-19"`

  - `"mcp-client-2025-04-04"`

  - `"mcp-client-2025-11-20"`

  - `"dev-full-thinking-2025-05-14"`

  - `"interleaved-thinking-2025-05-14"`

  - `"code-execution-2025-05-22"`

  - `"context-1m-2025-08-07"`

  - `"context-management-2025-06-27"`

  - `"model-context-window-exceeded-2025-08-26"`

  - `"fast-mode-2026-02-01"`

  - `"output-300k-2026-03-24"`

  - `"user-profiles-2026-03-24"`

  - `"user-profiles-2026-08-18"`

  - `"user-profiles-2026-09-04"`

  - `"advisor-tool-2026-03-01"`

  - `"managed-agents-2026-04-01"`

  - `"dreaming-2026-04-21"`

  - `"thinking-token-count-2026-05-13"`

  - `"server-side-fallback-2026-06-01"`

  - `"server-side-fallback-2026-07-01"`

  - `"fallback-credit-2026-06-01"`

  - `"fallback-credit-2026-07-01"`

  - `"agent-memory-2026-07-22"`

  - `"mid-conversation-tool-changes-2026-07-01"`

  - `"compact-2026-01-12"`

  - `"computer-use-2025-11-24"`

  - `"mcp-tunnels-2026-06-22"`

  - `"structured-outputs-2025-11-13"`

  - `"task-budgets-2026-03-13"`

  - `"thinking-display-updates-2026-08-18"`

  - `"mid-conversation-output-config-2026-07-01"`

  - `"thinking-binding-controls-2026-08-01"`

  - `"mid-conversation-system-clear-at-2026-08-21"`

  - `"compact-2026-09-04"`

  - `"inline-tools-2026-09-15"`

  - `"mcp-client-2026-09-15"`

  - `"ce-plugins-2026-09-01"`

  - `"spend-limit-reads-2026-09-26"`

  - `"telemetry-destinations-2026-08-11"`

  - `"webhooks-2026-10-07"`

  - `"admin-user-sign-out-2026-10-08"`

  - `"message-threads-2026-08-12"`

  - `"analytics-usage-cost-2026-08-24"`

  - `"experimental-claude-tag-2026-10-21"`

  - `"admin-ip-allowlist-2026-10-22"`

  - `"ce-claude-code-managed-settings-2026-10-06"`

  - `"ce-connectors-2026-09-16"`

  - `"ce-project-tags-2026-10-09"`

  - `"efs-2026-10-01"`

  - `"google-managed-data-controls-2026-09-01"`

  - `"mcp-client-2026-11-21"`

  - `"platform-efs-attestation-2026-11-05"`

  - `"resumption-2026-10-08"`

  - `"thinking-display-titles-2026-12-01"`

  - `"user-profiles-billing-2026-10-01"`

### Returns

- `data: array of BetaConnectorRequestBlock`

  - `type: "connector_request_block"`

    Object type. Always `connector_request_block`.

    default: connector_request_block

  - `created_at: string`

    RFC 3339 datetime string: when the block was last set. Setting an already-present block through this API leaves this value unchanged; an owner declining the connector with a block again in claude.ai updates it.

    format: date-time

  - `directory_connector: BetaDirectoryConnector`

    The blocked directory connector. When the connector directory does not show the listing to the organization, only `id` is set.

    - `type: "directory_connector"`

      Object type. Always `directory_connector`.

      default: directory_connector

    - `id: string`

      Tagged ID of the directory listing (`mcpd_` prefix). The same for every organization, and distinct from the `mcpsrv_` ID of an organization's enabled connector.

    - `description: string or null`

      The listing's one-line description; null when the listing gives none, or once delisted.

    - `directory_url: string or null`

      The listing's page in the connector directory on claude.ai; null when the listing has no page yet, or once delisted.

    - `name: string or null`

      The listing's display name as members see it. Once the directory no longer lists the connector, this is the last name the directory gave it, or null.

    - `url: string or null`

      The origin (`scheme://host[:port]`) of the server's URL, never its path or query; null when the listing has no fixed URL (either none, or one chosen when the connector is enabled), or once delisted.

- `next_page: string or null`

  Token to pass as `page` in the subsequent request to retrieve the next page of data.

### Example

```bash
curl https://api.anthropic.com/v1/organizations/connector_request_blocks \
    -H 'anthropic-version: 2026-10-21' \
    -H 'anthropic-beta: ce-connectors-2026-09-16' \
    -H "Authorization: Bearer $ANTHROPIC_API_KEY"
```

#### Response (200)

```json
{
  "data": [
    {
      "created_at": "2019-12-27T18:11:19.117Z",
      "directory_connector": {
        "id": "id",
        "description": "description",
        "directory_url": "directory_url",
        "name": "name",
        "type": "directory_connector",
        "url": "url"
      },
      "type": "connector_request_block"
    }
  ],
  "next_page": "next_page"
}
```
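
To read every block, a client can feed each response's `next_page` back in as `page`. This is a minimal sketch that assumes a null `next_page` marks the last page and that the cursor contains no double quotes. The function name `list_all_blocks` is hypothetical.

```bash
# Hypothetical helper: prints the response body of every page in turn.
list_all_blocks() {
  local page='' body
  while :; do
    # The page parameter is sent only once a cursor is known.
    body=$(curl -sS --fail --get \
      https://api.anthropic.com/v1/organizations/connector_request_blocks \
      --data-urlencode 'limit=1000' \
      ${page:+--data-urlencode "page=$page"} \
      -H 'anthropic-version: 2026-10-21' \
      -H 'anthropic-beta: ce-connectors-2026-09-16' \
      -H "Authorization: Bearer $ANTHROPIC_API_KEY") || return 1
    printf '%s\n' "$body"

    # Extracts a string next_page; a null value yields an empty string.
    # Assumption: the cursor contains no double quotes.
    page=$(printf '%s\n' "$body" | sed -n 's/.*"next_page": *"\([^"]*\)".*/\1/p')
    # Assumption: no cursor means this was the last page.
    [ -n "$page" ] || return 0
  done
}
```

The `sed` extraction keeps the sketch free of dependencies; a real JSON parser is the sturdier choice in production.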

## Get Connector Request Block

**GET** `/v1/organizations/connector_request_blocks/{directory_connector_id}`

Retrieve the organization's Connector Request Block for one directory connector.

Returns `404` when the connector is not blocked.

**Accepted credentials:** an Admin API key with the `read:connectors` or `read:org_audit` scope, or a Compliance Access Key with the `read:compliance_org_data` scope. The `read:compliance_org_data` scope is accepted only while the Compliance API is enabled.

Every request must include the beta header `anthropic-beta: ce-connectors-2026-09-16`. A request without it returns `404`, exactly as if the endpoint did not exist. The Connectors API is in beta and is available to Claude Enterprise organizations only. It is not available to Claude Platform (Claude Console) organizations, or to organizations with HIPAA readiness enabled.

### Path parameters

- `directory_connector_id: string`

  ID of the connector's listing in the connector directory (prefixed `mcpd_`), the same ID as `directory_connector.id` on Connector Requests and Connector Request Blocks.

### Query parameters

- `organization_id: optional string`

  With a `read:compliance_org_data` or `read:org_audit` key created for all of a parent organization's linked organizations, selects a child organization of that parent to read instead of the organization the key was created in. Pass the organization's UUID or its `org_`-prefixed ID; any other value returns `400`. An organization that is not a child of the key's parent, or where the Connectors API is not available, returns `404`. Any other key may pass only its own organization's ID; a different organization's ID returns `404`. A key with no organization of its own must always pass `organization_id`.

### Headers

- `"anthropic-beta": array of AnthropicBeta`

  This endpoint is in beta: requests must send `ce-connectors-2026-09-16` in this header.

  - `string`

  - `"computer-use-2024-10-22"`

  - `"computer-use-2025-01-24"`

  - `"output-128k-2025-02-19"`

  - `"mcp-client-2025-04-04"`

  - `"mcp-client-2025-11-20"`

  - `"dev-full-thinking-2025-05-14"`

  - `"interleaved-thinking-2025-05-14"`

  - `"code-execution-2025-05-22"`

  - `"context-1m-2025-08-07"`

  - `"context-management-2025-06-27"`

  - `"model-context-window-exceeded-2025-08-26"`

  - `"fast-mode-2026-02-01"`

  - `"output-300k-2026-03-24"`

  - `"user-profiles-2026-03-24"`

  - `"user-profiles-2026-08-18"`

  - `"user-profiles-2026-09-04"`

  - `"advisor-tool-2026-03-01"`

  - `"managed-agents-2026-04-01"`

  - `"dreaming-2026-04-21"`

  - `"thinking-token-count-2026-05-13"`

  - `"server-side-fallback-2026-06-01"`

  - `"server-side-fallback-2026-07-01"`

  - `"fallback-credit-2026-06-01"`

  - `"fallback-credit-2026-07-01"`

  - `"agent-memory-2026-07-22"`

  - `"mid-conversation-tool-changes-2026-07-01"`

  - `"compact-2026-01-12"`

  - `"computer-use-2025-11-24"`

  - `"mcp-tunnels-2026-06-22"`

  - `"structured-outputs-2025-11-13"`

  - `"task-budgets-2026-03-13"`

  - `"thinking-display-updates-2026-08-18"`

  - `"mid-conversation-output-config-2026-07-01"`

  - `"thinking-binding-controls-2026-08-01"`

  - `"mid-conversation-system-clear-at-2026-08-21"`

  - `"compact-2026-09-04"`

  - `"inline-tools-2026-09-15"`

  - `"mcp-client-2026-09-15"`

  - `"ce-plugins-2026-09-01"`

  - `"spend-limit-reads-2026-09-26"`

  - `"telemetry-destinations-2026-08-11"`

  - `"webhooks-2026-10-07"`

  - `"admin-user-sign-out-2026-10-08"`

  - `"message-threads-2026-08-12"`

  - `"analytics-usage-cost-2026-08-24"`

  - `"experimental-claude-tag-2026-10-21"`

  - `"admin-ip-allowlist-2026-10-22"`

  - `"ce-claude-code-managed-settings-2026-10-06"`

  - `"ce-connectors-2026-09-16"`

  - `"ce-project-tags-2026-10-09"`

  - `"efs-2026-10-01"`

  - `"google-managed-data-controls-2026-09-01"`

  - `"mcp-client-2026-11-21"`

  - `"platform-efs-attestation-2026-11-05"`

  - `"resumption-2026-10-08"`

  - `"thinking-display-titles-2026-12-01"`

  - `"user-profiles-billing-2026-10-01"`

### Returns

- `BetaConnectorRequestBlock object`

  Stops the organization's members from asking for one directory connector. It has
  no ID of its own and is addressed by `directory_connector.id`.

  - `type: "connector_request_block"`

    Object type. Always `connector_request_block`.

    default: connector_request_block

  - `created_at: string`

    RFC 3339 datetime string: when the block was last set. Setting an already-present block through this API leaves this value unchanged; an owner declining the connector with a block again in claude.ai updates it.

    format: date-time

  - `directory_connector: BetaDirectoryConnector`

    The blocked directory connector. When the connector directory does not show the listing to the organization, only `id` is set.

    - `type: "directory_connector"`

      Object type. Always `directory_connector`.

      default: directory_connector

    - `id: string`

      Tagged ID of the directory listing (`mcpd_` prefix). The same for every organization, and distinct from the `mcpsrv_` ID of an organization's enabled connector.

    - `description: string or null`

      The listing's one-line description; null when the listing gives none, or once delisted.

    - `directory_url: string or null`

      The listing's page in the connector directory on claude.ai; null when the listing has no page yet, or once delisted.

    - `name: string or null`

      The listing's display name as members see it. Once the directory no longer lists the connector, this is the last name the directory gave it, or null.

    - `url: string or null`

      The origin (`scheme://host[:port]`) of the server's URL, never its path or query; null when the listing has no fixed URL (either none, or one chosen when the connector is enabled), or once delisted.

### Example

```bash
curl "https://api.anthropic.com/v1/organizations/connector_request_blocks/$DIRECTORY_CONNECTOR_ID" \
    -H 'anthropic-version: 2026-10-21' \
    -H 'anthropic-beta: ce-connectors-2026-09-16' \
    -H "Authorization: Bearer $ANTHROPIC_API_KEY"
```

#### Response (200)

```json
{
  "created_at": "2019-12-27T18:11:19.117Z",
  "directory_connector": {
    "id": "id",
    "description": "description",
    "directory_url": "directory_url",
    "name": "name",
    "type": "directory_connector",
    "url": "url"
  },
  "type": "connector_request_block"
}
```
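
Since this endpoint returns `404` for a connector that is not blocked, the status code alone can serve as a yes/no check. A minimal sketch follows; the function name `is_blocked` and its exit codes are hypothetical, and it assumes the Connectors API is available to the key's organization, so that a `404` means "not blocked".

```bash
# Hypothetical helper. Exit codes (chosen for this sketch):
# 0 = blocked, 1 = not blocked, 2 = request failed or unexpected status.
is_blocked() {
  local code
  # Discards the body and captures only the HTTP status code.
  code=$(curl -sS -o /dev/null -w '%{http_code}' \
    "https://api.anthropic.com/v1/organizations/connector_request_blocks/$1" \
    -H 'anthropic-version: 2026-10-21' \
    -H 'anthropic-beta: ce-connectors-2026-09-16' \
    -H "Authorization: Bearer $ANTHROPIC_API_KEY") || return 2

  case "$code" in
    200) return 0 ;;
    # Assumption: the beta header was accepted, so 404 means "not blocked".
    404) return 1 ;;
    *) echo "unexpected HTTP status $code" >&2; return 2 ;;
  esac
}
```

For example, `is_blocked "$DIRECTORY_CONNECTOR_ID" && echo blocked` prints only when a block exists.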

## Set Connector Request Block

**POST** `/v1/organizations/connector_request_blocks/{directory_connector_id}`

Block one directory connector for the organization, whether or not any member asked
for it.

Members can no longer ask for the connector, and every member waiting on it is denied,
as with the Deny Connector Request endpoint. The block is set regardless of the Connector
Request's `status`. If a block is already present, it is returned unchanged. This
endpoint can block only a connector that the connector directory lists and shows to the
organization; any other connector returns `404`. To block a connector that the directory
no longer shows, deny its Connector Request with `block`. A block on a connector that the
organization has enabled takes effect once the connector is removed.

Setting a block happens in steps, and each step takes effect on its own. A `503` means
the call may have stopped partway: members it denied stay denied, no block was recorded,
and repeating the call finishes the work. A `503` with error code `block_not_recorded`
means that every waiting member was denied but the block was not recorded; repeat the
call to finish. If the directory has stopped showing the connector in the meantime, the
repeated call returns `404`; in that case, deny the connector's Connector Request with
`block` to set the block instead.
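
The retry behavior above can be sketched as a small loop: repeat on `503`, stop on `200`, and hand off to the deny path on `404`. The function name `set_block`, the five-attempt limit, the linear backoff, and the exit codes are assumptions made for this sketch, not values the API prescribes.

```bash
# Hypothetical helper. Exit codes (chosen for this sketch):
# 0 = block set, 1 = failed, 2 = connector cannot be blocked by this endpoint.
# Usage: set_block DIRECTORY_CONNECTOR_ID [MAX_ATTEMPTS]
set_block() {
  local id="$1" max_attempts="${2:-5}" attempt=1 code
  while :; do
    code=$(curl -sS -o /dev/null -w '%{http_code}' -X POST \
      "https://api.anthropic.com/v1/organizations/connector_request_blocks/$id" \
      -H 'Content-Length: 0' \
      -H 'anthropic-version: 2026-10-21' \
      -H 'anthropic-beta: ce-connectors-2026-09-16' \
      -H "Authorization: Bearer $ANTHROPIC_API_KEY") || return 1

    case "$code" in
      200) return 0 ;;
      404) echo "$id is not shown; deny its Connector Request with block" >&2
           return 2 ;;
      503) ;; # Possibly partial: continue to the retry logic below.
      *)   echo "unexpected HTTP status $code" >&2; return 1 ;;
    esac

    if [ "$attempt" -ge "$max_attempts" ]; then
      echo "gave up after $attempt attempts" >&2
      return 1
    fi
    # Assumption: linear backoff of 1s, 2s, 3s, ... between attempts.
    sleep "$attempt"
    attempt=$((attempt + 1))
  done
}
```

Repeating the call should be safe because an existing block is returned unchanged.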

**Accepted credentials:** an Admin API key with the `write:connector_requests` scope.

Every request must include the beta header `anthropic-beta: ce-connectors-2026-09-16`. A request without it returns `404`, exactly as if the endpoint did not exist. The Connectors API is in beta and is available to Claude Enterprise organizations only. It is not available to Claude Platform (Claude Console) organizations, or to organizations with HIPAA readiness enabled.

### Path parameters

- `directory_connector_id: string`

  ID of the connector's listing in the connector directory (prefixed `mcpd_`), the same ID as `directory_connector.id` on Connector Requests and Connector Request Blocks.

### Headers

- `"anthropic-beta": array of AnthropicBeta`

  This endpoint is in beta: requests must send `ce-connectors-2026-09-16` in this header.

  - `string`

  - `"computer-use-2024-10-22"`

  - `"computer-use-2025-01-24"`

  - `"output-128k-2025-02-19"`

  - `"mcp-client-2025-04-04"`

  - `"mcp-client-2025-11-20"`

  - `"dev-full-thinking-2025-05-14"`

  - `"interleaved-thinking-2025-05-14"`

  - `"code-execution-2025-05-22"`

  - `"context-1m-2025-08-07"`

  - `"context-management-2025-06-27"`

  - `"model-context-window-exceeded-2025-08-26"`

  - `"fast-mode-2026-02-01"`

  - `"output-300k-2026-03-24"`

  - `"user-profiles-2026-03-24"`

  - `"user-profiles-2026-08-18"`

  - `"user-profiles-2026-09-04"`

  - `"advisor-tool-2026-03-01"`

  - `"managed-agents-2026-04-01"`

  - `"dreaming-2026-04-21"`

  - `"thinking-token-count-2026-05-13"`

  - `"server-side-fallback-2026-06-01"`

  - `"server-side-fallback-2026-07-01"`

  - `"fallback-credit-2026-06-01"`

  - `"fallback-credit-2026-07-01"`

  - `"agent-memory-2026-07-22"`

  - `"mid-conversation-tool-changes-2026-07-01"`

  - `"compact-2026-01-12"`

  - `"computer-use-2025-11-24"`

  - `"mcp-tunnels-2026-06-22"`

  - `"structured-outputs-2025-11-13"`

  - `"task-budgets-2026-03-13"`

  - `"thinking-display-updates-2026-08-18"`

  - `"mid-conversation-output-config-2026-07-01"`

  - `"thinking-binding-controls-2026-08-01"`

  - `"mid-conversation-system-clear-at-2026-08-21"`

  - `"compact-2026-09-04"`

  - `"inline-tools-2026-09-15"`

  - `"mcp-client-2026-09-15"`

  - `"ce-plugins-2026-09-01"`

  - `"spend-limit-reads-2026-09-26"`

  - `"telemetry-destinations-2026-08-11"`

  - `"webhooks-2026-10-07"`

  - `"admin-user-sign-out-2026-10-08"`

  - `"message-threads-2026-08-12"`

  - `"analytics-usage-cost-2026-08-24"`

  - `"experimental-claude-tag-2026-10-21"`

  - `"admin-ip-allowlist-2026-10-22"`

  - `"ce-claude-code-managed-settings-2026-10-06"`

  - `"ce-connectors-2026-09-16"`

  - `"ce-project-tags-2026-10-09"`

  - `"efs-2026-10-01"`

  - `"google-managed-data-controls-2026-09-01"`

  - `"mcp-client-2026-11-21"`

  - `"platform-efs-attestation-2026-11-05"`

  - `"resumption-2026-10-08"`

  - `"thinking-display-titles-2026-12-01"`

  - `"user-profiles-billing-2026-10-01"`

### Returns

- `BetaConnectorRequestBlock object`

  Stops the organization's members from asking for one directory connector. It has
  no ID of its own and is addressed by `directory_connector.id`.

  - `type: "connector_request_block"`

    Object type. Always `connector_request_block`.

    default: connector_request_block

  - `created_at: string`

    RFC 3339 datetime string: when the block was last set. Setting an already-present block through this API leaves this value unchanged; an owner declining the connector with a block again in claude.ai updates it.

    format: date-time

  - `directory_connector: BetaDirectoryConnector`

    The blocked directory connector. When the connector directory does not show the listing to the organization, only `id` is set.

    - `type: "directory_connector"`

      Object type. Always `directory_connector`.

      default: directory_connector

    - `id: string`

      Tagged ID of the directory listing (`mcpd_` prefix). The same for every organization, and distinct from the `mcpsrv_` ID of an organization's enabled connector.

    - `description: string or null`

      The listing's one-line description; null when the listing gives none, or once delisted.

    - `directory_url: string or null`

      The listing's page in the connector directory on claude.ai; null when the listing has no page yet, or once delisted.

    - `name: string or null`

      The listing's display name as members see it. Once the directory no longer lists the connector, this is the last name the directory gave it, or null.

    - `url: string or null`

      The origin (`scheme://host[:port]`) of the server's URL, never its path or query; null when the listing has no fixed URL (either none, or one chosen when the connector is enabled), or once delisted.

### Errors

Any method can also return the general [HTTP errors](https://platform.claude.com/docs/en/api/errors?sdk=http).

Each code below is the value of `error.details.error_code` in the response body.

- `sandbox_egress_restricted` (HTTP status 403)

  The request came from a Claude sandbox with restricted network access, which is not allowed to make this request. Send it from outside the sandbox, or from a sandbox with unrestricted network access.

- `block_not_recorded` (HTTP status 503)

  The members waiting on the connector were denied, but the Connector Request Block could not be recorded. Repeat the request to finish.
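
A client might branch on `error.details.error_code` to decide what to do next. In this sketch, the function name `next_step` is hypothetical, and the sample body is an assumption trimmed to just the `error.details.error_code` path; real error bodies may carry more fields.

```bash
# Hypothetical helper: reads an error body on stdin, prints a suggested action.
next_step() {
  local error_code
  # Uses the first line that has an error_code value; empty when none does.
  error_code=$(sed -n 's/.*"error_code": *"\([^"]*\)".*/\1/p' | head -n 1)
  case "$error_code" in
    sandbox_egress_restricted) echo 'resend from outside the restricted sandbox' ;;
    block_not_recorded)        echo 'repeat the request' ;;
    *)                         echo 'see the general HTTP errors' ;;
  esac
}

# Assumed, trimmed error body for illustration only.
echo '{"error": {"details": {"error_code": "block_not_recorded"}}}' | next_step
# prints "repeat the request"
```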

### Example

```bash
curl "https://api.anthropic.com/v1/organizations/connector_request_blocks/$DIRECTORY_CONNECTOR_ID" \
    -X POST \
    -H 'Content-Length: 0' \
    -H 'anthropic-version: 2026-10-21' \
    -H 'anthropic-beta: ce-connectors-2026-09-16' \
    -H "Authorization: Bearer $ANTHROPIC_API_KEY"
```

#### Response (200)

```json
{
  "created_at": "2019-12-27T18:11:19.117Z",
  "directory_connector": {
    "id": "id",
    "description": "description",
    "directory_url": "directory_url",
    "name": "name",
    "type": "directory_connector",
    "url": "url"
  },
  "type": "connector_request_block"
}
```

## Delete Connector Request Block

**DELETE** `/v1/organizations/connector_request_blocks/{directory_connector_id}`

Remove the organization's Connector Request Block for one directory connector, so that
members can ask for the connector again.

Nothing else changes: members waiting on the connector keep waiting, and the connector
is not enabled. Returns `404` when the connector is not blocked, including when its
block was already removed.
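
A script that only needs the connector to end up unblocked can treat that `404` as success. A minimal sketch follows; the function name `ensure_unblocked` is hypothetical, and it assumes the Connectors API is available to the key's organization, so that a `404` means no block exists.

```bash
# Hypothetical helper: succeeds when no block remains after the call.
ensure_unblocked() {
  local code
  code=$(curl -sS -o /dev/null -w '%{http_code}' -X DELETE \
    "https://api.anthropic.com/v1/organizations/connector_request_blocks/$1" \
    -H 'anthropic-version: 2026-10-21' \
    -H 'anthropic-beta: ce-connectors-2026-09-16' \
    -H "Authorization: Bearer $ANTHROPIC_API_KEY") || return 1

  case "$code" in
    200) echo 'block removed' ;;
    # Assumption: the beta header was accepted, so 404 means "no block".
    404) echo 'no block to remove' ;;
    *) echo "unexpected HTTP status $code" >&2; return 1 ;;
  esac
}
```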

**Accepted credentials:** an Admin API key with the `write:connector_requests` scope.

Every request must include the beta header `anthropic-beta: ce-connectors-2026-09-16`. A request without it returns `404`, exactly as if the endpoint did not exist. The Connectors API is in beta and is available to Claude Enterprise organizations only. It is not available to Claude Platform (Claude Console) organizations, or to organizations with HIPAA readiness enabled.

### Path parameters

- `directory_connector_id: string`

  ID of the connector's listing in the connector directory (prefixed `mcpd_`), the same ID as `directory_connector.id` on Connector Requests and Connector Request Blocks.

### Headers

- `"anthropic-beta": array of AnthropicBeta`

  This endpoint is in beta: requests must send `ce-connectors-2026-09-16` in this header.

  - `string`

  - `"computer-use-2024-10-22"`

  - `"computer-use-2025-01-24"`

  - `"output-128k-2025-02-19"`

  - `"mcp-client-2025-04-04"`

  - `"mcp-client-2025-11-20"`

  - `"dev-full-thinking-2025-05-14"`

  - `"interleaved-thinking-2025-05-14"`

  - `"code-execution-2025-05-22"`

  - `"context-1m-2025-08-07"`

  - `"context-management-2025-06-27"`

  - `"model-context-window-exceeded-2025-08-26"`

  - `"fast-mode-2026-02-01"`

  - `"output-300k-2026-03-24"`

  - `"user-profiles-2026-03-24"`

  - `"user-profiles-2026-08-18"`

  - `"user-profiles-2026-09-04"`

  - `"advisor-tool-2026-03-01"`

  - `"managed-agents-2026-04-01"`

  - `"dreaming-2026-04-21"`

  - `"thinking-token-count-2026-05-13"`

  - `"server-side-fallback-2026-06-01"`

  - `"server-side-fallback-2026-07-01"`

  - `"fallback-credit-2026-06-01"`

  - `"fallback-credit-2026-07-01"`

  - `"agent-memory-2026-07-22"`

  - `"mid-conversation-tool-changes-2026-07-01"`

  - `"compact-2026-01-12"`

  - `"computer-use-2025-11-24"`

  - `"mcp-tunnels-2026-06-22"`

  - `"structured-outputs-2025-11-13"`

  - `"task-budgets-2026-03-13"`

  - `"thinking-display-updates-2026-08-18"`

  - `"mid-conversation-output-config-2026-07-01"`

  - `"thinking-binding-controls-2026-08-01"`

  - `"mid-conversation-system-clear-at-2026-08-21"`

  - `"compact-2026-09-04"`

  - `"inline-tools-2026-09-15"`

  - `"mcp-client-2026-09-15"`

  - `"ce-plugins-2026-09-01"`

  - `"spend-limit-reads-2026-09-26"`

  - `"telemetry-destinations-2026-08-11"`

  - `"webhooks-2026-10-07"`

  - `"admin-user-sign-out-2026-10-08"`

  - `"message-threads-2026-08-12"`

  - `"analytics-usage-cost-2026-08-24"`

  - `"experimental-claude-tag-2026-10-21"`

  - `"admin-ip-allowlist-2026-10-22"`

  - `"ce-claude-code-managed-settings-2026-10-06"`

  - `"ce-connectors-2026-09-16"`

  - `"ce-project-tags-2026-10-09"`

  - `"efs-2026-10-01"`

  - `"google-managed-data-controls-2026-09-01"`

  - `"mcp-client-2026-11-21"`

  - `"platform-efs-attestation-2026-11-05"`

  - `"resumption-2026-10-08"`

  - `"thinking-display-titles-2026-12-01"`

  - `"user-profiles-billing-2026-10-01"`

### Returns

- `BetaDeletedConnectorRequestBlock object`

  - `type: "connector_request_block_deleted"`

    Object type. Always `connector_request_block_deleted`.

    default: connector_request_block_deleted

  - `directory_connector_id: string`

    The directory connector whose block was removed (prefixed `mcpd_`).

### Errors

Any method can also return the general [HTTP errors](https://platform.claude.com/docs/en/api/errors?sdk=http).

Each code below is the value of `error.details.error_code` in the response body.

- `sandbox_egress_restricted` (HTTP status 403)

  The request came from a Claude sandbox with restricted network access, which is not allowed to make this request. Send it from outside the sandbox, or from a sandbox with unrestricted network access.

### Example

```bash
curl "https://api.anthropic.com/v1/organizations/connector_request_blocks/$DIRECTORY_CONNECTOR_ID" \
    -X DELETE \
    -H 'anthropic-version: 2026-10-21' \
    -H 'anthropic-beta: ce-connectors-2026-09-16' \
    -H "Authorization: Bearer $ANTHROPIC_API_KEY"
```

#### Response (200)

```json
{
  "directory_connector_id": "directory_connector_id",
  "type": "connector_request_block_deleted"
}
```

## Domain types

### Beta Block Not Recorded Error Details

- `BetaBlockNotRecordedErrorDetails object`

  - `error_code: "block_not_recorded"`

### Beta Block Not Removed Error Details

- `BetaBlockNotRemovedErrorDetails object`

  - `error_code: "block_not_removed"`

### Beta Connector Request Block

- `BetaConnectorRequestBlock object`

  Stops the organization's members from asking for one directory connector. It has
  no ID of its own and is addressed by `directory_connector.id`.

  - `type: "connector_request_block"`

    Object type. Always `connector_request_block`.

    default: connector_request_block

  - `created_at: string`

    RFC 3339 datetime string: when the block was last set. Setting an already-present block through this API leaves this value unchanged; an owner declining the connector with a block again in claude.ai updates it.

    format: date-time

  - `directory_connector: BetaDirectoryConnector`

    The blocked directory connector. When the connector directory does not show the listing to the organization, only `id` is set.

    - `type: "directory_connector"`

      Object type. Always `directory_connector`.

      default: directory_connector

    - `id: string`

      Tagged ID of the directory listing (`mcpd_` prefix). The same for every organization, and distinct from the `mcpsrv_` ID of an organization's enabled connector.

    - `description: string or null`

      The listing's one-line description; null when the listing gives none, or once delisted.

    - `directory_url: string or null`

      The listing's page in the connector directory on claude.ai; null when the listing has no page yet, or once delisted.

    - `name: string or null`

      The listing's display name as members see it. Once the directory no longer lists the connector, this is the last name the directory gave it, or null.

    - `url: string or null`

      The origin (`scheme://host[:port]`) of the server's URL, never its path or query; null when the listing has no fixed URL (either none, or one chosen when the connector is enabled), or once delisted.

### Beta Deleted Connector Request Block

- `BetaDeletedConnectorRequestBlock object`

  - `type: "connector_request_block_deleted"`

    Object type. Always `connector_request_block_deleted`.

    default: connector_request_block_deleted

  - `directory_connector_id: string`

    The directory connector whose block was removed (prefixed `mcpd_`).

## Errors

### block_not_recorded

HTTP status 503

- `error_code: "block_not_recorded"`

  The members waiting on the connector were denied, but the Connector Request Block could not be recorded. Repeat the request to finish.

  - `details: BetaBlockNotRecordedErrorDetails`

    - `error_code: "block_not_recorded"`

### block_not_removed

HTTP status 503

- `error_code: "block_not_removed"`

  The connector was enabled and the Connector Request approved, but its Connector Request Block could not be removed. Repeat the request, or delete the block, to finish.

  - `details: BetaBlockNotRemovedErrorDetails`

    - `error_code: "block_not_removed"`