---
title: Connector Requests
url: https://platform.claude.com/docs/en/api/beta/organization/connector_requests
---

# Connector Requests

## List Connector Requests

**GET** `/v1/organizations/connector_requests`

List the organization's Connector Requests, most recently requested first.

A Connector Request gathers the requests that the organization's members make for one
connector in claude.ai's connector directory. There is one Connector Request per
directory connector that a current member has asked for. It has no ID of its own and is
identified by `directory_connector.id`. Its `status` is `pending` while any member is
waiting for a decision; otherwise it reports the most recent decision, whether made
through this API or by an owner in claude.ai. When a member asks again after a decision,
the same Connector Request returns to `pending`. Only current members' requests count:
when a member leaves, their requests stop counting, and a Connector Request with no
requester left is no longer returned.
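
The status rule can be modeled locally. This is a minimal sketch, not the server's implementation: the `derive_status` helper and its input format (one line per current requester, a state followed by the decision time) are hypothetical, and it assumes the most recent decision is taken among current requesters.

```bash
# Hypothetical model of the status rule. Reads "<state> [decided_at]" lines on stdin,
# one per current requester, and prints the resulting status.
derive_status() {
  awk '
    # Any waiting member makes the whole request pending.
    $1 == "pending" { pending = 1; next }
    # Assumption: timestamps share one UTC RFC 3339 format, so they compare as strings.
    NF && $2 > latest { latest = $2; status = $1 }
    END {
      if (pending) print "pending"
      else if (status != "") print status
      else exit 1  # no requester left: the request is not returned at all
    }
  '
}

printf '%s\n' 'denied 2026-01-05T10:00:00Z' 'approved 2026-02-01T09:00:00Z' | derive_status
```

Adding a single `pending` line to that input turns the result into `pending`, which mirrors a member asking again after a decision.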

Filters combine and are applied again on every page. As a result, a Connector Request
decided while you page through `status[]=pending` drops out of later pages, and one that
a member asks for again while you page can appear twice or be skipped. A recent decision
or block change, made through this API or in claude.ai, may not show in reads right away.
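
Because a request can appear twice while you page, a client may want to deduplicate by `directory_connector.id`. A minimal sketch follows; the `list_pending_ids` helper is hypothetical, it resends the filter on every page, and it assumes IDs and cursors contain no escaped characters so that plain text matching is enough (a JSON parser such as `jq` would be sturdier).

```bash
# Hypothetical helper: prints each pending directory connector ID once.
list_pending_ids() {
  local page='' ids='' body
  while :; do
    # Send the same filter on every page, plus the cursor once there is one.
    set -- --data-urlencode 'status[]=pending' --data-urlencode 'limit=100'
    if [ -n "$page" ]; then
      set -- "$@" --data-urlencode "page=$page"
    fi
    body=$(curl -sSf -G "$@" \
      https://api.anthropic.com/v1/organizations/connector_requests \
      -H 'anthropic-version: 2026-10-21' \
      -H 'anthropic-beta: ce-connectors-2026-09-16' \
      -H "Authorization: Bearer $ANTHROPIC_API_KEY") || return 1
    # Collect every "id" value with the mcpd_ prefix (assumes no JSON escapes).
    ids=$(printf '%s\n%s' "$ids" \
      "$(printf '%s\n' "$body" | grep -o '"id": *"mcpd_[^"]*"' | cut -d'"' -f4)")
    # A null next_page does not match, which leaves the cursor empty and ends the loop.
    page=$(printf '%s\n' "$body" | sed -n 's/.*"next_page": *"\([^"]*\)".*/\1/p')
    [ -n "$page" ] || break
  done
  # Drop blank lines and repeats, keeping the first occurrence of each ID.
  printf '%s\n' "$ids" | awk 'NF && !seen[$0]++'
}
```

Deduplication handles repeats but not skips, so a job that must see every pending request may need to run the listing again later.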

**Accepted credentials:** an Admin API key with the `read:connectors` or `read:org_audit` scope, or a Compliance Access Key with the `read:compliance_org_data` scope. The `read:compliance_org_data` scope is accepted only while the Compliance API is enabled.

Every request must include the beta header `anthropic-beta: ce-connectors-2026-09-16`. A request without it returns `404`, exactly as if the endpoint did not exist. The Connectors API is in beta and is available to Claude Enterprise organizations only. It is not available to Claude Platform (Claude Console) organizations, or to organizations with HIPAA readiness enabled.

### Query parameters

- `"actor_ids[]": optional array of string`

  Only the Connector Requests these members asked for (user IDs, prefixed `user_`); at most 100.

- `"directory_connector_ids[]": optional array of string`

  Only the Connector Requests for these directory connectors (prefixed `mcpd_`); at most 100.

- `limit: optional number`

  Page size; default 20, max 100.

  default: 20, minimum: 1, maximum: 100

- `organization_id: optional string`

  The organization to read. A `read:compliance_org_data` or `read:org_audit` key created for all of a parent organization's linked organizations can pass a child organization of that parent, as the organization's UUID or its `org_`-prefixed ID, to read it instead of the organization the key was created in. A value in neither form returns a `400`; an organization that is not a child of the key's parent, or where the Connectors API is not available, returns a `404`. Any other key may pass only its own organization's ID; another organization returns a `404`. A key with no organization of its own must always pass `organization_id`.

- `page: optional string`

  Opaque cursor from a previous response's `next_page`.

- `"status[]": optional array of BetaConnectorRequestStatus`

  Only Connector Requests with these statuses. Omit for all.

  - `"approved"`

  - `"denied"`

  - `"pending"`
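
The array filters can be combined in one call. The sketch below asks for decided requests made by a set of members; the `list_decided_for_members` helper is hypothetical, and it assumes that several values are sent by repeating the `name[]=value` pair.

```bash
# Hypothetical helper: lists approved or denied requests made by the given user IDs.
list_decided_for_members() {
  local id
  # actor_ids[] accepts at most 100 values.
  if [ "$#" -lt 1 ] || [ "$#" -gt 100 ]; then
    echo 'pass between 1 and 100 user IDs' >&2
    return 2
  fi
  # Replace each user ID argument with a curl option pair.
  # Assumption: array values are sent as repeated name[]=value pairs.
  for id in "$@"; do
    shift
    set -- "$@" --data-urlencode "actor_ids[]=$id"
  done
  curl -sSf -G "$@" \
    --data-urlencode 'status[]=approved' \
    --data-urlencode 'status[]=denied' \
    https://api.anthropic.com/v1/organizations/connector_requests \
    -H 'anthropic-version: 2026-10-21' \
    -H 'anthropic-beta: ce-connectors-2026-09-16' \
    -H "Authorization: Bearer $ANTHROPIC_API_KEY"
}
```

With `-G`, curl appends the `--data-urlencode` pairs to the URL as a query string instead of sending them as a request body.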

### Headers

- `"anthropic-beta": array of AnthropicBeta`

  This endpoint is in beta: requests must send `ce-connectors-2026-09-16` in this header.

  - `string`

  - `"computer-use-2024-10-22"`

  - `"computer-use-2025-01-24"`

  - `"output-128k-2025-02-19"`

  - `"mcp-client-2025-04-04"`

  - `"mcp-client-2025-11-20"`

  - `"dev-full-thinking-2025-05-14"`

  - `"interleaved-thinking-2025-05-14"`

  - `"code-execution-2025-05-22"`

  - `"context-1m-2025-08-07"`

  - `"context-management-2025-06-27"`

  - `"model-context-window-exceeded-2025-08-26"`

  - `"fast-mode-2026-02-01"`

  - `"output-300k-2026-03-24"`

  - `"user-profiles-2026-03-24"`

  - `"user-profiles-2026-08-18"`

  - `"user-profiles-2026-09-04"`

  - `"advisor-tool-2026-03-01"`

  - `"managed-agents-2026-04-01"`

  - `"dreaming-2026-04-21"`

  - `"thinking-token-count-2026-05-13"`

  - `"server-side-fallback-2026-06-01"`

  - `"server-side-fallback-2026-07-01"`

  - `"fallback-credit-2026-06-01"`

  - `"fallback-credit-2026-07-01"`

  - `"agent-memory-2026-07-22"`

  - `"mid-conversation-tool-changes-2026-07-01"`

  - `"compact-2026-01-12"`

  - `"computer-use-2025-11-24"`

  - `"mcp-tunnels-2026-06-22"`

  - `"structured-outputs-2025-11-13"`

  - `"task-budgets-2026-03-13"`

  - `"thinking-display-updates-2026-08-18"`

  - `"mid-conversation-output-config-2026-07-01"`

  - `"thinking-binding-controls-2026-08-01"`

  - `"mid-conversation-system-clear-at-2026-08-21"`

  - `"compact-2026-09-04"`

  - `"inline-tools-2026-09-15"`

  - `"mcp-client-2026-09-15"`

  - `"ce-plugins-2026-09-01"`

  - `"spend-limit-reads-2026-09-26"`

  - `"telemetry-destinations-2026-08-11"`

  - `"webhooks-2026-10-07"`

  - `"admin-user-sign-out-2026-10-08"`

  - `"message-threads-2026-08-12"`

  - `"analytics-usage-cost-2026-08-24"`

  - `"experimental-claude-tag-2026-10-21"`

  - `"admin-ip-allowlist-2026-10-22"`

  - `"ce-claude-code-managed-settings-2026-10-06"`

  - `"ce-connectors-2026-09-16"`

  - `"ce-project-tags-2026-10-09"`

  - `"efs-2026-10-01"`

  - `"google-managed-data-controls-2026-09-01"`

  - `"mcp-client-2026-11-21"`

  - `"platform-efs-attestation-2026-11-05"`

  - `"resumption-2026-10-08"`

  - `"thinking-display-titles-2026-12-01"`

  - `"user-profiles-billing-2026-10-01"`

### Returns

- `data: array of BetaConnectorRequest`

  - `type: "connector_request"`

    Object type. Always `connector_request`.

    default: connector_request

  - `blocked: boolean`

    Whether a Connector Request Block is set on the connector, so that members cannot ask for it.

  - `connector_id: string or null`

    ID of the organization's Connector for this listing (prefixed `mcpsrv_`), however it was added. It is null while the organization has none, including after the organization has removed it.

  - `created_at: string`

    RFC 3339 datetime string: when the earliest of its current requesters asked.

    format: date-time

  - `directory_connector: BetaDirectoryConnector`

    The directory connector the members asked for.

    - `type: "directory_connector"`

      Object type. Always `directory_connector`.

      default: directory_connector

    - `id: string`

      Tagged ID of the directory listing (`mcpd_` prefix). The same for every organization; distinct from the `mcpsrv_` ID an organization's enabled connector has.

    - `description: string or null`

      The listing's one-line description; null when the listing gives none, or once delisted.

    - `directory_url: string or null`

      The listing's page in the connector directory on claude.ai; null when the listing has no page yet, or once delisted.

    - `name: string or null`

      The listing's display name as members see it; once the directory no longer lists the connector, the last name the directory gave it, or null.

    - `url: string or null`

      The origin (`scheme://host[:port]`) of the server's URL, never its path or query; null when the listing has no fixed URL (none, or one chosen at enable time), or once delisted.

  - `latest_requested_at: string`

    RFC 3339 datetime string: when a member most recently asked.

    format: date-time

  - `resolution_id: string or null`

    Identifies the decision that `status` reports (prefixed `rsln_`); the same for every requester that the decision answered. It is null while `pending`, or when the decision was made before decisions had identifiers.

  - `resolved_at: string or null`

    RFC 3339 datetime string: when the decision that `status` reports was made; null while `pending`.

    format: date-time

  - `resolved_by: BetaConnectorRequestResolvedBy or null`

    Who made the decision that `status` reports: an `api_actor` for an Admin API key (named even after the key is deleted), or a `user_actor` for an owner in claude.ai. It is null while `pending`, when the deciding owner has left the organization or deleted their account, or when Anthropic enabled the connector.

    - `BetaConnectorUserActor object`

      A member of the organization, by identity only: their user ID, name and
      email address.

      - `type: "user_actor"`

        Actor type. Always `user_actor`.

        default: user_actor

      - `email_address: string or null`

        The member's email address; null if the account was deleted.

      - `name: string or null`

        The member's full name; null if not set or the account was deleted.

      - `user_id: string`

        Tagged ID of the user (`user_` prefix).

    - `BetaConnectorAPIActor object`

      The Admin API key that acted, identified by its ID.

      - `type: "api_actor"`

        Actor type. Always `api_actor`.

        default: api_actor

      - `api_key_id: string`

        Tagged ID of the API key (`apikey_` prefix).

  - `status: BetaConnectorRequestStatus`

    `pending` while any member is waiting for a decision; otherwise the most recent decision, `approved` or `denied`, whether made through this API or in claude.ai. It reports the requests, not whether the connector is enabled now.

    - `"approved"`

    - `"denied"`

    - `"pending"`

- `next_page: string or null`

  Token to provide as `page` in the subsequent request to retrieve the next page of data.

### Errors

Any method can also return the general [HTTP errors](https://platform.claude.com/docs/en/api/errors?sdk=http).

Each code below is the value of `error.details.error_code` in the response body.

- `too_many_connector_requests` (HTTP status 400)

  There are more connector requests than this endpoint can read in one call, and retrying will not help. The message says which filter, if any, narrows the call.
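
Since retrying does not help with this error, a client can read `error.details.error_code` and report it separately. In this sketch the `list_first_page` helper and its exit codes are hypothetical.

```bash
# Hypothetical helper. Exit codes (chosen for this example): 0 success,
# 3 too many requests to read (narrow the filters, do not retry), 1 anything else.
list_first_page() {
  local out http body code
  # -w appends the HTTP status on its own line after the body.
  out=$(curl -sS -w '\n%{http_code}' \
    https://api.anthropic.com/v1/organizations/connector_requests \
    -H 'anthropic-version: 2026-10-21' \
    -H 'anthropic-beta: ce-connectors-2026-09-16' \
    -H "Authorization: Bearer $ANTHROPIC_API_KEY") || return 1
  http=$(printf '%s\n' "$out" | tail -n 1)
  body=$(printf '%s\n' "$out" | sed '$d')
  if [ "$http" = 200 ]; then
    printf '%s\n' "$body"
    return 0
  fi
  # Show the error body: its message names the filter that narrows the call, if any.
  printf '%s\n' "$body" >&2
  # Read error.details.error_code from the body.
  code=$(printf '%s\n' "$body" | jq -r '.error.details.error_code // empty')
  if [ "$code" = too_many_connector_requests ]; then
    return 3
  fi
  return 1
}
```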

### Example

```bash
curl https://api.anthropic.com/v1/organizations/connector_requests \
    -H 'anthropic-version: 2026-10-21' \
    -H 'anthropic-beta: ce-connectors-2026-09-16' \
    -H "Authorization: Bearer $ANTHROPIC_API_KEY"
```

#### Response (200)

```json
{
  "data": [
    {
      "blocked": true,
      "connector_id": "connector_id",
      "created_at": "2019-12-27T18:11:19.117Z",
      "directory_connector": {
        "id": "id",
        "description": "description",
        "directory_url": "directory_url",
        "name": "name",
        "type": "directory_connector",
        "url": "url"
      },
      "latest_requested_at": "2019-12-27T18:11:19.117Z",
      "resolution_id": "resolution_id",
      "resolved_at": "2019-12-27T18:11:19.117Z",
      "resolved_by": {
        "email_address": "email_address",
        "name": "name",
        "type": "user_actor",
        "user_id": "user_id"
      },
      "status": "approved",
      "type": "connector_request"
    }
  ],
  "next_page": "next_page"
}
```

## Get Connector Request

**GET** `/v1/organizations/connector_requests/{directory_connector_id}`

Retrieve the organization's Connector Request for one directory connector.

Returns `404` when no current member of the organization has asked for the connector.

**Accepted credentials:** an Admin API key with the `read:connectors` or `read:org_audit` scope, or a Compliance Access Key with the `read:compliance_org_data` scope. The `read:compliance_org_data` scope is accepted only while the Compliance API is enabled.

Every request must include the beta header `anthropic-beta: ce-connectors-2026-09-16`. A request without it returns `404`, exactly as if the endpoint did not exist. The Connectors API is in beta and is available to Claude Enterprise organizations only. It is not available to Claude Platform (Claude Console) organizations, or to organizations with HIPAA readiness enabled.
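
This endpoint can serve as an existence check. A minimal sketch, with a hypothetical `has_connector_request` helper: it always sends the beta header, and it assumes the Connectors API is available to the organization, so that a `404` means no current member has asked for the connector.

```bash
# Hypothetical helper. Exit codes (chosen for this example):
# 0 a request exists, 1 no current member has asked, 2 the check failed.
has_connector_request() {
  local http
  # Discard the body and keep only the HTTP status.
  http=$(curl -sS -o /dev/null -w '%{http_code}' \
    "https://api.anthropic.com/v1/organizations/connector_requests/$1" \
    -H 'anthropic-version: 2026-10-21' \
    -H 'anthropic-beta: ce-connectors-2026-09-16' \
    -H "Authorization: Bearer $ANTHROPIC_API_KEY") || return 2
  case $http in
    200) return 0 ;;
    # Assumption: the API is available here, so 404 means "no request".
    404) return 1 ;;
    *) echo "unexpected HTTP status $http" >&2; return 2 ;;
  esac
}
```

Without the beta header the same call would also return `404`, and the check would wrongly report that nobody asked.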

### Path parameters

- `directory_connector_id: string`

  ID of the connector's listing in the connector directory (prefixed `mcpd_`), the same ID as `directory_connector.id` on Connector Requests and Connector Request Blocks.

### Query parameters

- `organization_id: optional string`

  The organization to read. A `read:compliance_org_data` or `read:org_audit` key created for all of a parent organization's linked organizations can pass a child organization of that parent, as the organization's UUID or its `org_`-prefixed ID, to read it instead of the organization the key was created in. A value in neither form returns a `400`; an organization that is not a child of the key's parent, or where the Connectors API is not available, returns a `404`. Any other key may pass only its own organization's ID; another organization returns a `404`. A key with no organization of its own must always pass `organization_id`.
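
Reading a child organization's request might look like the sketch below. The `get_child_request` helper is hypothetical, and its local format check (an `org_` prefix or a hyphenated UUID) is an assumption meant only to catch typos before the API answers with a `400`.

```bash
# Hypothetical helper: get_child_request ORGANIZATION_ID DIRECTORY_CONNECTOR_ID
get_child_request() {
  local org="$1" id="$2"
  local hex='[0-9a-fA-F]'
  # Assumption: valid values are org_-prefixed IDs or UUIDs in 8-4-4-4-12 form.
  if ! printf '%s\n' "$org" | grep -Eq "^(org_.+|$hex{8}(-$hex{4}){3}-$hex{12})\$"; then
    echo "not a UUID or org_ ID: $org" >&2
    return 2
  fi
  # -G sends organization_id as a query parameter on the GET request.
  curl -sSf -G --data-urlencode "organization_id=$org" \
    "https://api.anthropic.com/v1/organizations/connector_requests/$id" \
    -H 'anthropic-version: 2026-10-21' \
    -H 'anthropic-beta: ce-connectors-2026-09-16' \
    -H "Authorization: Bearer $ANTHROPIC_API_KEY"
}
```

The check covers only the format; whether the organization is a child of the key's parent is decided by the API.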

### Headers

- `"anthropic-beta": array of AnthropicBeta`

  This endpoint is in beta: requests must send `ce-connectors-2026-09-16` in this header.

  - `string`

  - `"computer-use-2024-10-22"`

  - `"computer-use-2025-01-24"`

  - `"output-128k-2025-02-19"`

  - `"mcp-client-2025-04-04"`

  - `"mcp-client-2025-11-20"`

  - `"dev-full-thinking-2025-05-14"`

  - `"interleaved-thinking-2025-05-14"`

  - `"code-execution-2025-05-22"`

  - `"context-1m-2025-08-07"`

  - `"context-management-2025-06-27"`

  - `"model-context-window-exceeded-2025-08-26"`

  - `"fast-mode-2026-02-01"`

  - `"output-300k-2026-03-24"`

  - `"user-profiles-2026-03-24"`

  - `"user-profiles-2026-08-18"`

  - `"user-profiles-2026-09-04"`

  - `"advisor-tool-2026-03-01"`

  - `"managed-agents-2026-04-01"`

  - `"dreaming-2026-04-21"`

  - `"thinking-token-count-2026-05-13"`

  - `"server-side-fallback-2026-06-01"`

  - `"server-side-fallback-2026-07-01"`

  - `"fallback-credit-2026-06-01"`

  - `"fallback-credit-2026-07-01"`

  - `"agent-memory-2026-07-22"`

  - `"mid-conversation-tool-changes-2026-07-01"`

  - `"compact-2026-01-12"`

  - `"computer-use-2025-11-24"`

  - `"mcp-tunnels-2026-06-22"`

  - `"structured-outputs-2025-11-13"`

  - `"task-budgets-2026-03-13"`

  - `"thinking-display-updates-2026-08-18"`

  - `"mid-conversation-output-config-2026-07-01"`

  - `"thinking-binding-controls-2026-08-01"`

  - `"mid-conversation-system-clear-at-2026-08-21"`

  - `"compact-2026-09-04"`

  - `"inline-tools-2026-09-15"`

  - `"mcp-client-2026-09-15"`

  - `"ce-plugins-2026-09-01"`

  - `"spend-limit-reads-2026-09-26"`

  - `"telemetry-destinations-2026-08-11"`

  - `"webhooks-2026-10-07"`

  - `"admin-user-sign-out-2026-10-08"`

  - `"message-threads-2026-08-12"`

  - `"analytics-usage-cost-2026-08-24"`

  - `"experimental-claude-tag-2026-10-21"`

  - `"admin-ip-allowlist-2026-10-22"`

  - `"ce-claude-code-managed-settings-2026-10-06"`

  - `"ce-connectors-2026-09-16"`

  - `"ce-project-tags-2026-10-09"`

  - `"efs-2026-10-01"`

  - `"google-managed-data-controls-2026-09-01"`

  - `"mcp-client-2026-11-21"`

  - `"platform-efs-attestation-2026-11-05"`

  - `"resumption-2026-10-08"`

  - `"thinking-display-titles-2026-12-01"`

  - `"user-profiles-billing-2026-10-01"`

### Returns

- `BetaConnectorRequest object`

  The requests the organization's current members made for one directory connector,
  gathered into one object. It has no ID of its own and is addressed by
  `directory_connector.id`.

  - `type: "connector_request"`

    Object type. Always `connector_request`.

    default: connector_request

  - `blocked: boolean`

    Whether a Connector Request Block is set on the connector, so that members cannot ask for it.

  - `connector_id: string or null`

    ID of the organization's Connector for this listing (prefixed `mcpsrv_`), however it was added. It is null while the organization has none, including after the organization has removed it.

  - `created_at: string`

    RFC 3339 datetime string: when the earliest of its current requesters asked.

    format: date-time

  - `directory_connector: BetaDirectoryConnector`

    The directory connector the members asked for.

    - `type: "directory_connector"`

      Object type. Always `directory_connector`.

      default: directory_connector

    - `id: string`

      Tagged ID of the directory listing (`mcpd_` prefix). The same for every organization; distinct from the `mcpsrv_` ID an organization's enabled connector has.

    - `description: string or null`

      The listing's one-line description; null when the listing gives none, or once delisted.

    - `directory_url: string or null`

      The listing's page in the connector directory on claude.ai; null when the listing has no page yet, or once delisted.

    - `name: string or null`

      The listing's display name as members see it; once the directory no longer lists the connector, the last name the directory gave it, or null.

    - `url: string or null`

      The origin (`scheme://host[:port]`) of the server's URL, never its path or query; null when the listing has no fixed URL (none, or one chosen at enable time), or once delisted.

  - `latest_requested_at: string`

    RFC 3339 datetime string: when a member most recently asked.

    format: date-time

  - `resolution_id: string or null`

    Identifies the decision that `status` reports (prefixed `rsln_`); the same for every requester that the decision answered. It is null while `pending`, or when the decision was made before decisions had identifiers.

  - `resolved_at: string or null`

    RFC 3339 datetime string: when the decision that `status` reports was made; null while `pending`.

    format: date-time

  - `resolved_by: BetaConnectorRequestResolvedBy or null`

    Who made the decision that `status` reports: an `api_actor` for an Admin API key (named even after the key is deleted), or a `user_actor` for an owner in claude.ai. It is null while `pending`, when the deciding owner has left the organization or deleted their account, or when Anthropic enabled the connector.

    - `BetaConnectorUserActor object`

      A member of the organization, by identity only: their user ID, name and
      email address.

      - `type: "user_actor"`

        Actor type. Always `user_actor`.

        default: user_actor

      - `email_address: string or null`

        The member's email address; null if the account was deleted.

      - `name: string or null`

        The member's full name; null if not set or the account was deleted.

      - `user_id: string`

        Tagged ID of the user (`user_` prefix).

    - `BetaConnectorAPIActor object`

      The Admin API key that acted, identified by its ID.

      - `type: "api_actor"`

        Actor type. Always `api_actor`.

        default: api_actor

      - `api_key_id: string`

        Tagged ID of the API key (`apikey_` prefix).

  - `status: BetaConnectorRequestStatus`

    `pending` while any member is waiting for a decision; otherwise the most recent decision, `approved` or `denied`, whether made through this API or in claude.ai. It reports the requests, not whether the connector is enabled now.

    - `"approved"`

    - `"denied"`

    - `"pending"`

### Errors

Any method can also return the general [HTTP errors](https://platform.claude.com/docs/en/api/errors?sdk=http).

Each code below is the value of `error.details.error_code` in the response body.

- `too_many_connector_requests` (HTTP status 400)

  There are more connector requests than this endpoint can read in one call, and retrying will not help. The message says which filter, if any, narrows the call.

### Example

```bash
curl "https://api.anthropic.com/v1/organizations/connector_requests/$DIRECTORY_CONNECTOR_ID" \
    -H 'anthropic-version: 2026-10-21' \
    -H 'anthropic-beta: ce-connectors-2026-09-16' \
    -H "Authorization: Bearer $ANTHROPIC_API_KEY"
```

#### Response (200)

```json
{
  "blocked": true,
  "connector_id": "connector_id",
  "created_at": "2019-12-27T18:11:19.117Z",
  "directory_connector": {
    "id": "id",
    "description": "description",
    "directory_url": "directory_url",
    "name": "name",
    "type": "directory_connector",
    "url": "url"
  },
  "latest_requested_at": "2019-12-27T18:11:19.117Z",
  "resolution_id": "resolution_id",
  "resolved_at": "2019-12-27T18:11:19.117Z",
  "resolved_by": {
    "email_address": "email_address",
    "name": "name",
    "type": "user_actor",
    "user_id": "user_id"
  },
  "status": "approved",
  "type": "connector_request"
}
```

## Approve Connector Request

**POST** `/v1/organizations/connector_requests/{directory_connector_id}/approve`

Approve the organization's Connector Request for one directory connector: enable the
connector for the organization and approve every member waiting on it.

The connector is enabled exactly as when an owner enables it in claude.ai with no
options: under the listing's name and URL, without managed sign-in, and with no RBAC
Role assignment, so members whose role grants all connectors can use it at once. Every
waiting member is approved, with the calling key as `resolved_by` and one new
`resolution_id`. Any Connector Request Block on the connector is removed, and the
returned Connector Request's `connector_id` is the enabled Connector's ID. If the
organization already has a Connector for the listing, nothing is created and the members
are approved against the existing Connector.

The call is accepted while the Connector Request is `pending` or `approved`. While it is
`approved` and the organization still has the Connector, the call enables nothing and
only removes any block. While it is `denied`, the call returns a `400` with error code
`connector_request_denied`, because enabling a connector with nobody waiting would
leave the status `denied`. Enable the connector in claude.ai's settings instead, or
remove any Connector Request Block and approve after a member asks again.
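
One way to respect these states is to read the request first and skip the call while it is `denied`. This is a sketch: the `approve_unless_denied` helper is hypothetical, and it assumes one key holds both the `read:connectors` and `write:connector_requests` scopes and that `status` appears only once in the response.

```bash
# Hypothetical helper: approves only while the request is pending or approved.
approve_unless_denied() {
  local url="https://api.anthropic.com/v1/organizations/connector_requests/$1"
  local body state
  # Keep the shared headers in the positional parameters so both calls reuse them.
  # Assumption: this key can both read and write Connector Requests.
  set -- -H 'anthropic-version: 2026-10-21' \
    -H 'anthropic-beta: ce-connectors-2026-09-16' \
    -H "Authorization: Bearer $ANTHROPIC_API_KEY"
  body=$(curl -sSf "$url" "$@") || return 1
  # Assumption: "status" appears once in the body.
  state=$(printf '%s\n' "$body" | sed -n 's/.*"status": *"\([a-z]*\)".*/\1/p')
  case $state in
    pending|approved) curl -sSf -X POST "$url/approve" -H 'Content-Length: 0' "$@" ;;
    *) echo "not approving: status is '$state'" >&2; return 2 ;;
  esac
}
```

Reads can lag behind recent decisions, so the `POST` can still fail with `connector_request_denied`; the check only avoids the common case.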

While the organization has no Connector for the listing, some connectors cannot be
enabled through this API, and the call returns a `400`:

- `connector_requires_setup`: the connector needs input at enable time that only
  claude.ai's settings can take; `details.setup` says which input.
- `connector_previously_removed`: the organization enabled the connector earlier and has
  since removed it.
- `legal_attestation_required`: the organization must accept legal terms each time it
  enables a connector, which applies to any connector.
- `connector_unavailable`: the connector cannot be enabled in claude.ai either.

In the first three cases an owner can enable the connector in claude.ai, which approves
this request; in the last, deny the request so that the members waiting on it are
answered. Approvals that enable a connector are also rate limited per organization,
beyond the Admin API's request limits, and a `429` means nothing changed.
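
An automated approver can map these error codes to a follow-up action. The `next_step` helper and its action names below are hypothetical, a sketch of the guidance rather than part of the API.

```bash
# Hypothetical helper: maps an approve error code to a follow-up action name.
# The action names are invented for this example.
next_step() {
  case $1 in
    # An owner enabling the connector in claude.ai approves the request.
    connector_requires_setup|connector_previously_removed|legal_attestation_required)
      echo ask-owner-to-enable ;;
    # Nobody can enable it, so answer the waiting members with a denial.
    connector_unavailable)
      echo deny-request ;;
    # Any other code needs a person to look at it.
    *)
      echo escalate ;;
  esac
}

next_step connector_unavailable  # prints deny-request
```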

Approval happens in steps that each take effect on their own. A `503` means the call
may have stopped partway: a Connector it enabled stays enabled, members it approved stay
approved, and repeating the call finishes the work. A `503` with error code
`block_not_removed` means that everything except removing the block was done; repeat the
call, or delete the Connector Request Block, to finish.
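
Because repeating the call completes a partial approval and a `429` changes nothing, both can be retried. A minimal sketch with exponential backoff follows; the `approve_with_retry` helper, the five-attempt limit, and the delays are assumptions, not values the API prescribes.

```bash
# Hypothetical helper: retries an approval on 429 and 503.
approve_with_retry() {
  local attempt=1 delay=1 http
  while :; do
    http=$(curl -sS -o /dev/null -w '%{http_code}' -X POST \
      "https://api.anthropic.com/v1/organizations/connector_requests/$1/approve" \
      -H 'Content-Length: 0' \
      -H 'anthropic-version: 2026-10-21' \
      -H 'anthropic-beta: ce-connectors-2026-09-16' \
      -H "Authorization: Bearer $ANTHROPIC_API_KEY") || return 1
    case $http in
      200) return 0 ;;
      429|503) ;;  # nothing changed, or the work is partly done: repeat the call
      *) echo "approve failed with HTTP $http" >&2; return 1 ;;
    esac
    # Assumption: give up after 5 attempts, waiting 1, 2, 4, then 8 seconds between them.
    if [ "$attempt" -ge 5 ]; then
      echo "approve still failing with HTTP $http" >&2
      return 1
    fi
    sleep "$delay"
    attempt=$((attempt + 1))
    delay=$((delay * 2))
  done
}
```

A `400` ends the loop at once, since those errors call for a different action rather than another attempt.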

**Accepted credentials:** an Admin API key with the `write:connector_requests` scope.

Every request must include the beta header `anthropic-beta: ce-connectors-2026-09-16`. A request without it returns `404`, exactly as if the endpoint did not exist. The Connectors API is in beta and is available to Claude Enterprise organizations only. It is not available to Claude Platform (Claude Console) organizations, or to organizations with HIPAA readiness enabled.

### Path parameters

- `directory_connector_id: string`

  ID of the connector's listing in the connector directory (prefixed `mcpd_`), the same ID as `directory_connector.id` on Connector Requests and Connector Request Blocks.

### Headers

- `"anthropic-beta": array of AnthropicBeta`

  This endpoint is in beta: requests must send `ce-connectors-2026-09-16` in this header.

  - `string`

  - `"computer-use-2024-10-22"`

  - `"computer-use-2025-01-24"`

  - `"output-128k-2025-02-19"`

  - `"mcp-client-2025-04-04"`

  - `"mcp-client-2025-11-20"`

  - `"dev-full-thinking-2025-05-14"`

  - `"interleaved-thinking-2025-05-14"`

  - `"code-execution-2025-05-22"`

  - `"context-1m-2025-08-07"`

  - `"context-management-2025-06-27"`

  - `"model-context-window-exceeded-2025-08-26"`

  - `"fast-mode-2026-02-01"`

  - `"output-300k-2026-03-24"`

  - `"user-profiles-2026-03-24"`

  - `"user-profiles-2026-08-18"`

  - `"user-profiles-2026-09-04"`

  - `"advisor-tool-2026-03-01"`

  - `"managed-agents-2026-04-01"`

  - `"dreaming-2026-04-21"`

  - `"thinking-token-count-2026-05-13"`

  - `"server-side-fallback-2026-06-01"`

  - `"server-side-fallback-2026-07-01"`

  - `"fallback-credit-2026-06-01"`

  - `"fallback-credit-2026-07-01"`

  - `"agent-memory-2026-07-22"`

  - `"mid-conversation-tool-changes-2026-07-01"`

  - `"compact-2026-01-12"`

  - `"computer-use-2025-11-24"`

  - `"mcp-tunnels-2026-06-22"`

  - `"structured-outputs-2025-11-13"`

  - `"task-budgets-2026-03-13"`

  - `"thinking-display-updates-2026-08-18"`

  - `"mid-conversation-output-config-2026-07-01"`

  - `"thinking-binding-controls-2026-08-01"`

  - `"mid-conversation-system-clear-at-2026-08-21"`

  - `"compact-2026-09-04"`

  - `"inline-tools-2026-09-15"`

  - `"mcp-client-2026-09-15"`

  - `"ce-plugins-2026-09-01"`

  - `"spend-limit-reads-2026-09-26"`

  - `"telemetry-destinations-2026-08-11"`

  - `"webhooks-2026-10-07"`

  - `"admin-user-sign-out-2026-10-08"`

  - `"message-threads-2026-08-12"`

  - `"analytics-usage-cost-2026-08-24"`

  - `"experimental-claude-tag-2026-10-21"`

  - `"admin-ip-allowlist-2026-10-22"`

  - `"ce-claude-code-managed-settings-2026-10-06"`

  - `"ce-connectors-2026-09-16"`

  - `"ce-project-tags-2026-10-09"`

  - `"efs-2026-10-01"`

  - `"google-managed-data-controls-2026-09-01"`

  - `"mcp-client-2026-11-21"`

  - `"platform-efs-attestation-2026-11-05"`

  - `"resumption-2026-10-08"`

  - `"thinking-display-titles-2026-12-01"`

  - `"user-profiles-billing-2026-10-01"`

### Returns

- `BetaConnectorRequest object`

  The requests the organization's current members made for one directory connector,
  gathered into one object. It has no ID of its own and is addressed by
  `directory_connector.id`.

  - `type: "connector_request"`

    Object type. Always `connector_request`.

    default: connector_request

  - `blocked: boolean`

    Whether a Connector Request Block is set on the connector, so that members cannot ask for it.

  - `connector_id: string or null`

    ID of the organization's Connector for this listing (prefixed `mcpsrv_`), however it was added. It is null while the organization has none, including after the organization has removed it.

  - `created_at: string`

    RFC 3339 datetime string: when the earliest of its current requesters asked.

    format: date-time

  - `directory_connector: BetaDirectoryConnector`

    The directory connector the members asked for.

    - `type: "directory_connector"`

      Object type. Always `directory_connector`.

      default: directory_connector

    - `id: string`

      Tagged ID of the directory listing (`mcpd_` prefix). The same for every organization; distinct from the `mcpsrv_` ID an organization's enabled connector has.

    - `description: string or null`

      The listing's one-line description; null when the listing gives none, or once delisted.

    - `directory_url: string or null`

      The listing's page in the connector directory on claude.ai; null when the listing has no page yet, or once delisted.

    - `name: string or null`

      The listing's display name as members see it; once the directory no longer lists the connector, the last name the directory gave it, or null.

    - `url: string or null`

      The origin (`scheme://host[:port]`) of the server's URL, never its path or query; null when the listing has no fixed URL (none, or one chosen at enable time), or once delisted.

  - `latest_requested_at: string`

    RFC 3339 datetime string: when a member most recently asked.

    format: date-time

  - `resolution_id: string or null`

    Identifies the decision that `status` reports (prefixed `rsln_`); the same for every requester that the decision answered. It is null while `pending`, or when the decision was made before decisions had identifiers.

  - `resolved_at: string or null`

    RFC 3339 datetime string: when the decision that `status` reports was made; null while `pending`.

    format: date-time

  - `resolved_by: BetaConnectorRequestResolvedBy or null`

    Who made the decision that `status` reports: an `api_actor` for an Admin API key (named even after the key is deleted), or a `user_actor` for an owner in claude.ai. It is null while `pending`, when the deciding owner has left the organization or deleted their account, or when Anthropic enabled the connector.

    - `BetaConnectorUserActor object`

      A member of the organization, by identity only: their user ID, name and
      email address.

      - `type: "user_actor"`

        Actor type. Always `user_actor`.

        default: user_actor

      - `email_address: string or null`

        The member's email address; null if the account was deleted.

      - `name: string or null`

        The member's full name; null if not set or the account was deleted.

      - `user_id: string`

        Tagged ID of the user (`user_` prefix).

    - `BetaConnectorAPIActor object`

      The Admin API key that acted, identified by its ID.

      - `type: "api_actor"`

        Actor type. Always `api_actor`.

        default: api_actor

      - `api_key_id: string`

        Tagged ID of the API key (`apikey_` prefix).

  - `status: BetaConnectorRequestStatus`

    `pending` while any member is waiting for a decision; otherwise the most recent decision, `approved` or `denied`, whether made through this API or in claude.ai. It reports the requests, not whether the connector is enabled now.

    - `"approved"`

    - `"denied"`

    - `"pending"`

### Errors

Any method can also return the general [HTTP errors](https://platform.claude.com/docs/en/api/errors?sdk=http).

Each code below is the value of `error.details.error_code` in the response body.

- `cmek_key_disabled` (HTTP status 400)

  The workspace's customer-managed encryption key is disabled or revoked. Re-enable the key, then retry.

- `connector_previously_removed` (HTTP status 400)

  The organization enabled this connector earlier and has since removed it. Only an owner in claude.ai can enable it again, and doing so approves the Connector Request.

- `connector_request_denied` (HTTP status 400)

  The Connector Request was denied and no member is waiting on it, so it cannot be approved. Enable the connector in claude.ai's settings, or remove any Connector Request Block and approve after a member asks again.

- `connector_requires_setup` (HTTP status 400)

  Enabling the connector needs input that only claude.ai's settings can take, so it cannot be enabled through this API. An owner who enables it in claude.ai approves the Connector Request.

- `connector_unavailable` (HTTP status 400)

  The connector cannot be enabled for the organization, through this API or in claude.ai: for example, the connector directory no longer lists it or does not offer it to the organization. Deny the Connector Request so that the members waiting on it are answered.

- `legal_attestation_required` (HTTP status 400)

  The organization must accept legal terms each time it enables a connector, which only a signed-in owner can do, so the connector cannot be enabled through this API. An owner who enables it in claude.ai approves the Connector Request.

- `too_many_connector_requests` (HTTP status 400)

  There are more connector requests than this endpoint can read in one call, and retrying will not help. The message says which filter, if any, narrows the call.

- `sandbox_egress_restricted` (HTTP status 403)

  The request came from a Claude sandbox with restricted network access, which is not allowed to make this request. Send it from outside the sandbox, or from a sandbox with unrestricted network access.

- `block_not_removed` (HTTP status 503)

  The connector was enabled and the Connector Request approved, but its Connector Request Block could not be removed. Repeat the request, or delete the block, to finish.

### Example

```bash
curl "https://api.anthropic.com/v1/organizations/connector_requests/$DIRECTORY_CONNECTOR_ID/approve" \
    -X POST \
    -H 'Content-Length: 0' \
    -H 'anthropic-version: 2026-10-21' \
    -H 'anthropic-beta: ce-connectors-2026-09-16' \
    -H "Authorization: Bearer $ANTHROPIC_API_KEY"
```

#### Response (200)

```json
{
  "blocked": true,
  "connector_id": "connector_id",
  "created_at": "2019-12-27T18:11:19.117Z",
  "directory_connector": {
    "id": "id",
    "description": "description",
    "directory_url": "directory_url",
    "name": "name",
    "type": "directory_connector",
    "url": "url"
  },
  "latest_requested_at": "2019-12-27T18:11:19.117Z",
  "resolution_id": "resolution_id",
  "resolved_at": "2019-12-27T18:11:19.117Z",
  "resolved_by": {
    "email_address": "email_address",
    "name": "name",
    "type": "user_actor",
    "user_id": "user_id"
  },
  "status": "approved",
  "type": "connector_request"
}
```

## Deny Connector Request

**POST** `/v1/organizations/connector_requests/{directory_connector_id}/deny`

Deny the organization's Connector Request for one directory connector. Every member
waiting on it is denied, and when `block` is `true` the connector is also blocked, so
that members can no longer ask for it.

The denial records the calling API key as `resolved_by` and gets one new `resolution_id`.
Members are not emailed; claude.ai shows them the outcome. While the Connector Request
is `denied`, the call is accepted as a retry, and sets the block if `block` is `true`
and no block is set yet. While the Connector Request is `approved`, the call returns a `400`
with error code `connector_request_approved`. In that case, set a Connector Request Block
instead if members should not be able to ask for the connector again.

A denial runs in steps, and each step takes effect on its own. A `503` means the call may
have stopped partway: members it already denied stay denied, and repeating the call
finishes the rest. A `503` with error code `block_not_recorded` means that the members
were denied but the block was not recorded. Repeat the call to finish.
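
Because repeating the call finishes a partial denial, a client can retry on `503`. A minimal sketch follows. The function name `deny_with_retry`, the limit of five attempts, and the delay between them are assumptions, as is sending the body as JSON.

```bash
# Hypothetical helper. Usage: deny_with_retry DIRECTORY_CONNECTOR_ID true|false
deny_with_retry() {
  local id="$1" block="$2" attempt=1 code
  local max_attempts=5  # assumption: choose a limit that suits your job
  while :; do
    # Discard the response body and keep only the HTTP status code.
    code=$(curl -s -o /dev/null -w '%{http_code}' \
        "https://api.anthropic.com/v1/organizations/connector_requests/$id/deny" \
        -X POST \
        -H 'Content-Type: application/json' \
        -H 'anthropic-version: 2026-10-21' \
        -H 'anthropic-beta: ce-connectors-2026-09-16' \
        -H "Authorization: Bearer $ANTHROPIC_API_KEY" \
        -d "{\"block\": $block}")
    if [ "$code" = 200 ]; then
      return 0
    fi
    # Retry only on 503, and give up once the attempts are used.
    if [ "$code" != 503 ] || [ "$attempt" -ge "$max_attempts" ]; then
      echo "deny failed with HTTP $code after $attempt attempt(s)" >&2
      return 1
    fi
    sleep $((attempt * 2))  # assumption: simple linear backoff
    attempt=$((attempt + 1))
  done
}
```

Every attempt sends the same `block` value, so a retry after `block_not_recorded` still asks for the block.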

**Accepted credentials:** an Admin API key with the `write:connector_requests` scope.

Every request must include the beta header `anthropic-beta: ce-connectors-2026-09-16`. A request without it returns `404`, exactly as if the endpoint did not exist. The Connectors API is in beta and is available to Claude Enterprise organizations only. It is not available to Claude Platform (Claude Console) organizations, or to organizations with HIPAA readiness enabled.

### Path parameters

- `directory_connector_id: string`

  ID of the connector's listing in the connector directory (prefixed `mcpd_`), the same ID as `directory_connector.id` on Connector Requests and Connector Request Blocks.

### Headers

- `"anthropic-beta": array of AnthropicBeta`

  This endpoint is in beta: requests must send `ce-connectors-2026-09-16` in this header.

  - `string`

  - `"computer-use-2024-10-22"`

  - `"computer-use-2025-01-24"`

  - `"output-128k-2025-02-19"`

  - `"mcp-client-2025-04-04"`

  - `"mcp-client-2025-11-20"`

  - `"dev-full-thinking-2025-05-14"`

  - `"interleaved-thinking-2025-05-14"`

  - `"code-execution-2025-05-22"`

  - `"context-1m-2025-08-07"`

  - `"context-management-2025-06-27"`

  - `"model-context-window-exceeded-2025-08-26"`

  - `"fast-mode-2026-02-01"`

  - `"output-300k-2026-03-24"`

  - `"user-profiles-2026-03-24"`

  - `"user-profiles-2026-08-18"`

  - `"user-profiles-2026-09-04"`

  - `"advisor-tool-2026-03-01"`

  - `"managed-agents-2026-04-01"`

  - `"dreaming-2026-04-21"`

  - `"thinking-token-count-2026-05-13"`

  - `"server-side-fallback-2026-06-01"`

  - `"server-side-fallback-2026-07-01"`

  - `"fallback-credit-2026-06-01"`

  - `"fallback-credit-2026-07-01"`

  - `"agent-memory-2026-07-22"`

  - `"mid-conversation-tool-changes-2026-07-01"`

  - `"compact-2026-01-12"`

  - `"computer-use-2025-11-24"`

  - `"mcp-tunnels-2026-06-22"`

  - `"structured-outputs-2025-11-13"`

  - `"task-budgets-2026-03-13"`

  - `"thinking-display-updates-2026-08-18"`

  - `"mid-conversation-output-config-2026-07-01"`

  - `"thinking-binding-controls-2026-08-01"`

  - `"mid-conversation-system-clear-at-2026-08-21"`

  - `"compact-2026-09-04"`

  - `"inline-tools-2026-09-15"`

  - `"mcp-client-2026-09-15"`

  - `"ce-plugins-2026-09-01"`

  - `"spend-limit-reads-2026-09-26"`

  - `"telemetry-destinations-2026-08-11"`

  - `"webhooks-2026-10-07"`

  - `"admin-user-sign-out-2026-10-08"`

  - `"message-threads-2026-08-12"`

  - `"analytics-usage-cost-2026-08-24"`

  - `"experimental-claude-tag-2026-10-21"`

  - `"admin-ip-allowlist-2026-10-22"`

  - `"ce-claude-code-managed-settings-2026-10-06"`

  - `"ce-connectors-2026-09-16"`

  - `"ce-project-tags-2026-10-09"`

  - `"efs-2026-10-01"`

  - `"google-managed-data-controls-2026-09-01"`

  - `"mcp-client-2026-11-21"`

  - `"platform-efs-attestation-2026-11-05"`

  - `"resumption-2026-10-08"`

  - `"thinking-display-titles-2026-12-01"`

  - `"user-profiles-billing-2026-10-01"`

### Body parameters

- `block: optional boolean`

  Also set a Connector Request Block on the connector, so that members can no longer ask for it. Defaults to `false`.
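
A request without a body leaves `block` at `false`. A minimal sketch of a denial that also sets the block, assuming the body is sent as JSON; the function name `deny_and_block` is hypothetical.

```bash
# Hypothetical helper. Usage: deny_and_block DIRECTORY_CONNECTOR_ID
deny_and_block() {
  # Assumption: the body parameter is sent as a JSON object.
  curl "https://api.anthropic.com/v1/organizations/connector_requests/$1/deny" \
      -X POST \
      -H 'Content-Type: application/json' \
      -H 'anthropic-version: 2026-10-21' \
      -H 'anthropic-beta: ce-connectors-2026-09-16' \
      -H "Authorization: Bearer $ANTHROPIC_API_KEY" \
      -d '{"block": true}'
}
```

The same request also adds a block to a Connector Request that is already `denied` and not yet blocked.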

### Returns

- `BetaConnectorRequest object`

  The requests the organization's current members made for one directory connector,
  gathered into one object. It has no ID of its own and is addressed by
  `directory_connector.id`.

  - `type: "connector_request"`

    Object type. Always `connector_request`.

    default: connector_request

  - `blocked: boolean`

    Whether a Connector Request Block is set on the connector, so that members cannot ask for it.

  - `connector_id: string or null`

    ID of the organization's Connector for this listing (prefixed `mcpsrv_`), however it was added. null while the organization has none, including after it removed one.

  - `created_at: string`

    RFC 3339 datetime string: when the earliest of its current requesters asked.

    format: date-time

  - `directory_connector: BetaDirectoryConnector`

    The directory connector the members asked for.

    - `type: "directory_connector"`

      Object type. Always `directory_connector`.

      default: directory_connector

    - `id: string`

      Tagged ID of the directory listing (`mcpd_` prefix). The same for every organization; distinct from the `mcpsrv_` ID an organization's enabled connector has.

    - `description: string or null`

      The listing's one-line description; null when the listing gives none, or once delisted.

    - `directory_url: string or null`

      The listing's page in the connector directory on claude.ai; null when the listing has no page yet, or once delisted.

    - `name: string or null`

      The listing's display name as members see it; once the directory no longer lists the connector, the last name the directory gave it, or null.

    - `url: string or null`

      The origin (`scheme://host[:port]`) of the server's URL, never its path or query; null when the listing has no fixed URL (none, or one chosen at enable time), or once delisted.

  - `latest_requested_at: string`

    RFC 3339 datetime string: when a member most recently asked.

    format: date-time

  - `resolution_id: string or null`

    Identifies the decision that `status` reports (prefixed `rsln_`); every requester entry answered by that decision carries the same value. null while `pending`, or when that decision was made before decisions had identifiers.

  - `resolved_at: string or null`

    RFC 3339 datetime string: when the decision that `status` reports was made; null while `pending`.

    format: date-time

  - `resolved_by: BetaConnectorRequestResolvedBy or null`

    Who made the decision that `status` reports: an `api_actor` for an Admin API key, named even after the key is deleted, or a `user_actor` for an owner in claude.ai. null while `pending`, when the deciding owner has left the organization or deleted their account, or when Anthropic enabled the connector.

    - `BetaConnectorUserActor object`

      A member of the organization, by identity only: their user ID, name and
      email address.

      - `type: "user_actor"`

        Actor type. Always `user_actor`.

        default: user_actor

      - `email_address: string or null`

        The member's email address; null if the account was deleted.

      - `name: string or null`

        The member's full name; null if not set or the account was deleted.

      - `user_id: string`

        Tagged ID of the user (`user_` prefix).

    - `BetaConnectorAPIActor object`

      The Admin API key that acted, identified by its ID.

      - `type: "api_actor"`

        Actor type. Always `api_actor`.

        default: api_actor

      - `api_key_id: string`

        Tagged ID of the API key (`apikey_` prefix).

  - `status: BetaConnectorRequestStatus`

    `pending` while any member is waiting for a decision; otherwise the most recent decision, `approved` or `denied`, whether made through this API or in claude.ai. It reports the requests, not whether the connector is enabled now.

    - `"approved"`

    - `"denied"`

    - `"pending"`

### Errors

Any method can also return the general [HTTP errors](https://platform.claude.com/docs/en/api/errors?sdk=http).

Each code below is the value of `error.details.error_code` in the response body.

- `connector_request_approved` (HTTP status 400)

  The Connector Request is already approved and no member is waiting on it, so it cannot be denied. Set a Connector Request Block if members should not be able to ask for the connector again.

- `too_many_connector_requests` (HTTP status 400)

  There are more connector requests than this endpoint can read in one call, and retrying will not help. The error message names the filter, if any, that narrows the call.

- `sandbox_egress_restricted` (HTTP status 403)

  The request came from a Claude sandbox with restricted network access, and such a sandbox is not allowed to make this request. Send it from outside the sandbox, or from a sandbox with unrestricted network access.

- `block_not_recorded` (HTTP status 503)

  The members waiting on the connector were denied, but the Connector Request Block could not be recorded. Repeat the request to finish.

### Example

```bash
curl https://api.anthropic.com/v1/organizations/connector_requests/$DIRECTORY_CONNECTOR_ID/deny \
    -X POST \
    -H 'anthropic-version: 2026-10-21' \
    -H 'anthropic-beta: ce-connectors-2026-09-16' \
    -H "Authorization: Bearer $ANTHROPIC_API_KEY"
```

#### Response (200)

```json
{
  "blocked": true,
  "connector_id": "connector_id",
  "created_at": "2019-12-27T18:11:19.117Z",
  "directory_connector": {
    "id": "id",
    "description": "description",
    "directory_url": "directory_url",
    "name": "name",
    "type": "directory_connector",
    "url": "url"
  },
  "latest_requested_at": "2019-12-27T18:11:19.117Z",
  "resolution_id": "resolution_id",
  "resolved_at": "2019-12-27T18:11:19.117Z",
  "resolved_by": {
    "email_address": "email_address",
    "name": "name",
    "type": "user_actor",
    "user_id": "user_id"
  },
  "status": "approved",
  "type": "connector_request"
}
```

## Domain types

### Beta Connector Request

- `BetaConnectorRequest object`

  The requests the organization's current members made for one directory connector,
  gathered into one object. It has no ID of its own and is addressed by
  `directory_connector.id`.

  - `type: "connector_request"`

    Object type. Always `connector_request`.

    default: connector_request

  - `blocked: boolean`

    Whether a Connector Request Block is set on the connector, so that members cannot ask for it.

  - `connector_id: string or null`

    ID of the organization's Connector for this listing (prefixed `mcpsrv_`), however it was added. null while the organization has none, including after it removed one.

  - `created_at: string`

    RFC 3339 datetime string: when the earliest of its current requesters asked.

    format: date-time

  - `directory_connector: BetaDirectoryConnector`

    The directory connector the members asked for.

    - `type: "directory_connector"`

      Object type. Always `directory_connector`.

      default: directory_connector

    - `id: string`

      Tagged ID of the directory listing (`mcpd_` prefix). The same for every organization; distinct from the `mcpsrv_` ID an organization's enabled connector has.

    - `description: string or null`

      The listing's one-line description; null when the listing gives none, or once delisted.

    - `directory_url: string or null`

      The listing's page in the connector directory on claude.ai; null when the listing has no page yet, or once delisted.

    - `name: string or null`

      The listing's display name as members see it; once the directory no longer lists the connector, the last name the directory gave it, or null.

    - `url: string or null`

      The origin (`scheme://host[:port]`) of the server's URL, never its path or query; null when the listing has no fixed URL (none, or one chosen at enable time), or once delisted.

  - `latest_requested_at: string`

    RFC 3339 datetime string: when a member most recently asked.

    format: date-time

  - `resolution_id: string or null`

    Identifies the decision that `status` reports (prefixed `rsln_`); every requester entry answered by that decision carries the same value. null while `pending`, or when that decision was made before decisions had identifiers.

  - `resolved_at: string or null`

    RFC 3339 datetime string: when the decision that `status` reports was made; null while `pending`.

    format: date-time

  - `resolved_by: BetaConnectorRequestResolvedBy or null`

    Who made the decision that `status` reports: an `api_actor` for an Admin API key, named even after the key is deleted, or a `user_actor` for an owner in claude.ai. null while `pending`, when the deciding owner has left the organization or deleted their account, or when Anthropic enabled the connector.

    - `BetaConnectorUserActor object`

      A member of the organization, by identity only: their user ID, name and
      email address.

      - `type: "user_actor"`

        Actor type. Always `user_actor`.

        default: user_actor

      - `email_address: string or null`

        The member's email address; null if the account was deleted.

      - `name: string or null`

        The member's full name; null if not set or the account was deleted.

      - `user_id: string`

        Tagged ID of the user (`user_` prefix).

    - `BetaConnectorAPIActor object`

      The Admin API key that acted, identified by its ID.

      - `type: "api_actor"`

        Actor type. Always `api_actor`.

        default: api_actor

      - `api_key_id: string`

        Tagged ID of the API key (`apikey_` prefix).

  - `status: BetaConnectorRequestStatus`

    `pending` while any member is waiting for a decision; otherwise the most recent decision, `approved` or `denied`, whether made through this API or in claude.ai. It reports the requests, not whether the connector is enabled now.

    - `"approved"`

    - `"denied"`

    - `"pending"`
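
The rule for `status` can be modeled from the individual requests. This is a minimal sketch of the rule as described, not the server's implementation. The function name `derive_status`, its line-based input, and the sample timestamps are hypothetical, and it assumes all timestamps are UTC in the same format, so that they compare correctly as strings.

```bash
# Hypothetical helper. Reads one "STATUS RESOLVED_AT" line per current
# member's request and prints the status of the Connector Request.
derive_status() {
  awk '
    # Any waiting member makes the whole Connector Request pending.
    $1 == "pending" { pending = 1 }
    # Otherwise track the decision with the latest timestamp.
    # Assumption: same-format UTC timestamps, compared as strings.
    $1 != "pending" && $2 > latest { latest = $2; status = $1 }
    END { print (pending ? "pending" : status) }
  '
}

printf '%s\n' 'denied 2026-01-05T10:00:00Z' 'approved 2026-02-01T09:00:00Z' | derive_status  # approved
printf '%s\n' 'approved 2026-02-01T09:00:00Z' 'pending' | derive_status  # pending
```

The second call shows why a decided Connector Request returns to `pending` when a member asks again.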

### Beta Connector Request Approved Error Details

- `BetaConnectorRequestApprovedErrorDetails object`

  - `error_code: "connector_request_approved"`

### Beta Connector Request Denied Error Details

- `BetaConnectorRequestDeniedErrorDetails object`

  - `error_code: "connector_request_denied"`

### Beta Connector Request Resolved By

- `BetaConnectorRequestResolvedBy = BetaConnectorUserActor or BetaConnectorAPIActor`

  - `BetaConnectorUserActor object`

    A member of the organization, by identity only: their user ID, name and
    email address.

    - `type: "user_actor"`

      Actor type. Always `user_actor`.

      default: user_actor

    - `email_address: string or null`

      The member's email address; null if the account was deleted.

    - `name: string or null`

      The member's full name; null if not set or the account was deleted.

    - `user_id: string`

      Tagged ID of the user (`user_` prefix).

  - `BetaConnectorAPIActor object`

    The Admin API key that acted, identified by its ID.

    - `type: "api_actor"`

      Actor type. Always `api_actor`.

      default: api_actor

    - `api_key_id: string`

      Tagged ID of the API key (`apikey_` prefix).
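
The two variants carry different fields, so a reader should branch on `type`, and on null where `resolved_by` is nullable. A minimal sketch, assuming `jq` is installed; the function name `describe_resolver` and its output wording are hypothetical.

```bash
# Hypothetical helper (assumes jq). Reads a Connector Request as JSON on
# stdin and prints who made the decision.
describe_resolver() {
  jq -r '
    .resolved_by as $r
    | if $r == null then "no resolver"
      elif $r.type == "api_actor" then "API key \($r.api_key_id)"
      # name and email_address can be null, so fall back to user_id.
      elif $r.type == "user_actor" then "user \($r.name // $r.email_address // $r.user_id)"
      else "unknown actor type \($r.type)"
      end
  '
}
```

A null `resolved_by` does not imply `pending`: it is also null when the deciding owner has left or deleted their account, or when Anthropic enabled the connector, so check `status` separately.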

### Beta Connector Request Status

- `BetaConnectorRequestStatus = "approved" or "denied" or "pending"`

  - `"approved"`

  - `"denied"`

  - `"pending"`

### Beta Too Many Connector Requests Error Details

- `BetaTooManyConnectorRequestsErrorDetails object`

  - `error_code: "too_many_connector_requests"`

## Errors

### connector_request_approved

HTTP status 400

- `error_code: "connector_request_approved"`

  The Connector Request is already approved and no member is waiting on it, so it cannot be denied. Set a Connector Request Block if members should not be able to ask for the connector again.

  - `details: BetaConnectorRequestApprovedErrorDetails`

    - `error_code: "connector_request_approved"`

### connector_request_denied

HTTP status 400

- `error_code: "connector_request_denied"`

  The Connector Request was denied and no member is waiting on it, so it cannot be approved. Enable the connector in claude.ai's settings, or remove any Connector Request Block and approve after a member asks again.

  - `details: BetaConnectorRequestDeniedErrorDetails`

    - `error_code: "connector_request_denied"`

### too_many_connector_requests

HTTP status 400

- `error_code: "too_many_connector_requests"`

  There are more connector requests than this endpoint can read in one call, and retrying will not help. The error message names the filter, if any, that narrows the call.

  - `details: BetaTooManyConnectorRequestsErrorDetails`

    - `error_code: "too_many_connector_requests"`
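
All three errors share HTTP status 400, so the status alone does not tell them apart; the code at `error.details.error_code` does. A minimal sketch of reading it, assuming `jq` is installed and that some error responses may carry no such code; the function name `error_code_of` is hypothetical.

```bash
# Hypothetical helper (assumes jq). Reads an error response body on stdin and
# prints error.details.error_code, or nothing when the field is absent or null.
error_code_of() {
  jq -r '.error.details.error_code // empty'
}
```

For example, `curl -s ... | error_code_of` prints `connector_request_approved` when a deny call hits an approved Connector Request.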

## Connector Requests › Requesters

### List Connector Request Requesters

**GET** `/v1/organizations/connector_requests/{directory_connector_id}/requesters`

List the members who asked for one directory connector, one entry per request, newest
first.

Only current members' requests are listed, and a member who asked again after a
decision has a separate entry for each request. The entries answered by one decision
share its `resolution_id`, so filter by `resolution_ids[]` to list the members that
decision covered. Returns `404` when no current member of the organization has asked
for the connector.
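
A minimal sketch of that filter, taking the `resolution_id` from a decided Connector Request. The function name `requesters_for_decision` is hypothetical, and it fetches only the first page.

```bash
# Hypothetical helper.
# Usage: requesters_for_decision DIRECTORY_CONNECTOR_ID RESOLUTION_ID
requesters_for_decision() {
  # -G moves the data into the query string. curl encodes only the value,
  # so the [] in the parameter name is written pre-encoded as %5B%5D.
  curl -G "https://api.anthropic.com/v1/organizations/connector_requests/$1/requesters" \
      --data-urlencode "resolution_ids%5B%5D=$2" \
      -H 'anthropic-version: 2026-10-21' \
      -H 'anthropic-beta: ce-connectors-2026-09-16' \
      -H "Authorization: Bearer $ANTHROPIC_API_KEY"
}
```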

**Accepted credentials:** an Admin API key with the `read:connectors` or `read:org_audit` scope, or a Compliance Access Key with the `read:compliance_org_data` scope. The `read:compliance_org_data` scope is accepted only while the Compliance API is enabled.

Every request must include the beta header `anthropic-beta: ce-connectors-2026-09-16`. A request without it returns `404`, exactly as if the endpoint did not exist. The Connectors API is in beta and is available to Claude Enterprise organizations only. It is not available to Claude Platform (Claude Console) organizations, or to organizations with HIPAA readiness enabled.

#### Path parameters

- `directory_connector_id: string`

  ID of the connector's listing in the connector directory (prefixed `mcpd_`), the same ID as `directory_connector.id` on Connector Requests and Connector Request Blocks.

#### Query parameters

- `"actor_ids[]": optional array of string`

  Only these members' requests (user IDs, prefixed `user_`); at most 100.

- `limit: optional number`

  Page size; default 20, max 100.

  default: 20, minimum: 1, maximum: 100

- `organization_id: optional string`

  The organization to read, given as its UUID or its `org_`-prefixed ID. A `read:compliance_org_data` or `read:org_audit` key created for all of a parent organization's linked organizations can pass a child organization of that parent, which is read instead of the organization the key was created in. A value in neither format returns a 400; an organization that is not a child of the key's parent, or where the Connectors API is not available, returns a 404. Any other key may pass only its own organization's ID; another organization returns a 404. A key with no organization of its own must always pass `organization_id`.

- `page: optional string`

  Opaque cursor from a previous response's `next_page`.

- `"resolution_ids[]": optional array of string`

  Only the requests these decisions answered (`resolution_id` values, prefixed `rsln_`); at most 100.

- `"status[]": optional array of BetaConnectorRequestStatus`

  Only requests with these statuses. Omit for all.

  - `"approved"`

  - `"denied"`

  - `"pending"`
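
A minimal sketch that combines several of these parameters to read the decided requests in a child organization. It assumes a key created for all of the parent's linked organizations, and that an array parameter takes several values by being repeated. The function name `decided_requests_in_child` is hypothetical.

```bash
# Hypothetical helper.
# Usage: decided_requests_in_child DIRECTORY_CONNECTOR_ID ORGANIZATION_ID
decided_requests_in_child() {
  # Assumption: repeating status[] (encoded as status%5B%5D) passes two values.
  curl -G "https://api.anthropic.com/v1/organizations/connector_requests/$1/requesters" \
      --data-urlencode "organization_id=$2" \
      --data-urlencode 'status%5B%5D=approved' \
      --data-urlencode 'status%5B%5D=denied' \
      --data-urlencode 'limit=100' \
      -H 'anthropic-version: 2026-10-21' \
      -H 'anthropic-beta: ce-connectors-2026-09-16' \
      -H "Authorization: Bearer $ANTHROPIC_API_KEY"
}
```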

#### Headers

- `"anthropic-beta": array of AnthropicBeta`

  This endpoint is in beta: requests must send `ce-connectors-2026-09-16` in this header.

  - `string`

  - `"computer-use-2024-10-22"`

  - `"computer-use-2025-01-24"`

  - `"output-128k-2025-02-19"`

  - `"mcp-client-2025-04-04"`

  - `"mcp-client-2025-11-20"`

  - `"dev-full-thinking-2025-05-14"`

  - `"interleaved-thinking-2025-05-14"`

  - `"code-execution-2025-05-22"`

  - `"context-1m-2025-08-07"`

  - `"context-management-2025-06-27"`

  - `"model-context-window-exceeded-2025-08-26"`

  - `"fast-mode-2026-02-01"`

  - `"output-300k-2026-03-24"`

  - `"user-profiles-2026-03-24"`

  - `"user-profiles-2026-08-18"`

  - `"user-profiles-2026-09-04"`

  - `"advisor-tool-2026-03-01"`

  - `"managed-agents-2026-04-01"`

  - `"dreaming-2026-04-21"`

  - `"thinking-token-count-2026-05-13"`

  - `"server-side-fallback-2026-06-01"`

  - `"server-side-fallback-2026-07-01"`

  - `"fallback-credit-2026-06-01"`

  - `"fallback-credit-2026-07-01"`

  - `"agent-memory-2026-07-22"`

  - `"mid-conversation-tool-changes-2026-07-01"`

  - `"compact-2026-01-12"`

  - `"computer-use-2025-11-24"`

  - `"mcp-tunnels-2026-06-22"`

  - `"structured-outputs-2025-11-13"`

  - `"task-budgets-2026-03-13"`

  - `"thinking-display-updates-2026-08-18"`

  - `"mid-conversation-output-config-2026-07-01"`

  - `"thinking-binding-controls-2026-08-01"`

  - `"mid-conversation-system-clear-at-2026-08-21"`

  - `"compact-2026-09-04"`

  - `"inline-tools-2026-09-15"`

  - `"mcp-client-2026-09-15"`

  - `"ce-plugins-2026-09-01"`

  - `"spend-limit-reads-2026-09-26"`

  - `"telemetry-destinations-2026-08-11"`

  - `"webhooks-2026-10-07"`

  - `"admin-user-sign-out-2026-10-08"`

  - `"message-threads-2026-08-12"`

  - `"analytics-usage-cost-2026-08-24"`

  - `"experimental-claude-tag-2026-10-21"`

  - `"admin-ip-allowlist-2026-10-22"`

  - `"ce-claude-code-managed-settings-2026-10-06"`

  - `"ce-connectors-2026-09-16"`

  - `"ce-project-tags-2026-10-09"`

  - `"efs-2026-10-01"`

  - `"google-managed-data-controls-2026-09-01"`

  - `"mcp-client-2026-11-21"`

  - `"platform-efs-attestation-2026-11-05"`

  - `"resumption-2026-10-08"`

  - `"thinking-display-titles-2026-12-01"`

  - `"user-profiles-billing-2026-10-01"`

#### Returns

- `data: array of BetaConnectorRequestRequester`

  - `type: "connector_request_requester"`

    Object type. Always `connector_request_requester`.

    default: connector_request_requester

  - `actor: BetaConnectorUserActor or BetaConnectorAPIActor`

    The member who asked, as a `user_actor`.

    - `BetaConnectorUserActor object`

      A member of the organization, by identity only: their user ID, name and
      email address.

      - `type: "user_actor"`

        Actor type. Always `user_actor`.

        default: user_actor

      - `email_address: string or null`

        The member's email address; null if the account was deleted.

      - `name: string or null`

        The member's full name; null if not set or the account was deleted.

      - `user_id: string`

        Tagged ID of the user (`user_` prefix).

    - `BetaConnectorAPIActor object`

      The Admin API key that acted, identified by its ID.

      - `type: "api_actor"`

        Actor type. Always `api_actor`.

        default: api_actor

      - `api_key_id: string`

        Tagged ID of the API key (`apikey_` prefix).

  - `created_at: string`

    RFC 3339 datetime string: when the member asked.

    format: date-time

  - `directory_connector_id: string`

    The Connector Request this entry belongs to: the directory connector's ID (prefixed `mcpd_`).

  - `resolution_id: string or null`

    Identifies the decision that answered this request (prefixed `rsln_`), as on a Connector Request's `resolution_id`, and null in the same cases.

  - `resolved_at: string or null`

    RFC 3339 datetime string: when this request was decided; null while `pending`.

    format: date-time

  - `resolved_by: BetaConnectorRequestResolvedBy or null`

    Who decided this request, as on a Connector Request's `resolved_by`, and null in the same cases.

    - `BetaConnectorUserActor object`

      A member of the organization, by identity only: their user ID, name and
      email address.

    - `BetaConnectorAPIActor object`

      The Admin API key that acted, identified by its ID.

  - `status: BetaConnectorRequestStatus`

    `pending` until this request is decided, then `approved` or `denied`.

    - `"approved"`

    - `"denied"`

    - `"pending"`

- `next_page: string or null`

  Token to pass as `page` in the next request to retrieve the next page of data.
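
A minimal sketch of paging through every entry, assuming `jq` is installed and that `next_page` is null on the last page. The function name `list_all_requesters` is hypothetical.

```bash
# Hypothetical helper (assumes jq). Prints one tab-separated
# "user_id status" line per request.
# Usage: list_all_requesters DIRECTORY_CONNECTOR_ID
list_all_requesters() {
  local id="$1" page="" body
  while :; do
    # Rebuild the query arguments; add the cursor after the first page.
    set -- --data-urlencode 'limit=100'
    if [ -n "$page" ]; then
      set -- "$@" --data-urlencode "page=$page"
    fi
    # -f makes curl exit non-zero on an HTTP error, which stops the loop.
    body=$(curl -sf -G \
        "https://api.anthropic.com/v1/organizations/connector_requests/$id/requesters" \
        "$@" \
        -H 'anthropic-version: 2026-10-21' \
        -H 'anthropic-beta: ce-connectors-2026-09-16' \
        -H "Authorization: Bearer $ANTHROPIC_API_KEY") || return 1
    printf '%s\n' "$body" | jq -r '.data[] | [.actor.user_id, .status] | @tsv'
    # Assumption: a null next_page marks the last page.
    page=$(printf '%s\n' "$body" | jq -r '.next_page // empty')
    [ -n "$page" ] || break
  done
}
```

The cursor is opaque, so the sketch passes it back unchanged apart from URL encoding.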

#### Errors

Any method can also return the general [HTTP errors](https://platform.claude.com/docs/en/api/errors?sdk=http).

Each code below is the value of `error.details.error_code` in the response body.

- `too_many_connector_requests` (HTTP status 400)

  There are more connector requests than this endpoint can read in one call, and retrying will not help. The error message names the filter, if any, that narrows the call.

#### Example

```bash
curl "https://api.anthropic.com/v1/organizations/connector_requests/$DIRECTORY_CONNECTOR_ID/requesters" \
    -H 'anthropic-version: 2026-10-21' \
    -H 'anthropic-beta: ce-connectors-2026-09-16' \
    -H "Authorization: Bearer $ANTHROPIC_API_KEY"
```

##### Response (200)

```json
{
  "data": [
    {
      "actor": {
        "email_address": "email_address",
        "name": "name",
        "type": "user_actor",
        "user_id": "user_id"
      },
      "created_at": "2019-12-27T18:11:19.117Z",
      "directory_connector_id": "directory_connector_id",
      "resolution_id": "resolution_id",
      "resolved_at": "2019-12-27T18:11:19.117Z",
      "resolved_by": {
        "email_address": "email_address",
        "name": "name",
        "type": "user_actor",
        "user_id": "user_id"
      },
      "status": "approved",
      "type": "connector_request_requester"
    }
  ],
  "next_page": "next_page"
}
```