---
title: Connectors
url: https://platform.claude.com/docs/en/api/beta/organization/analytics/connectors
---

# Connectors

## Get Connector Usage

**GET** `/v1/organizations/analytics/connectors`

Get per-connector usage for a single day or a date range, with cursor-based pagination.

Returns connector usage metrics for the organization, sorted by connector
name by default. Connector names are normalized across their sources: for
example, "Atlassian MCP server" and "mcp-atlassian" both appear as
"atlassian". Use `group_by[]` to break usage out per member, per RBAC
group, or per product surface, and `filter[]` to scope results; the
parameter descriptions list the supported dimensions. Available to
organizations on a Claude Enterprise plan. Requires an API key with the
`read:analytics` scope.
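
A minimal sketch of a single-day request broken out by product surface. The function name `connector_usage_by_product` is hypothetical, and the sketch assumes `ANTHROPIC_API_KEY` holds a key with the `read:analytics` scope. The URL and headers are the ones used in this page's example request.

```bash
# Hypothetical helper: one UTC day of connector usage, grouped by product.
# Assumes ANTHROPIC_API_KEY is set to a key with the read:analytics scope.
connector_usage_by_product() {
  # -G sends the --data-urlencode pairs as query parameters on a GET request.
  curl -sS -G https://api.anthropic.com/v1/organizations/analytics/connectors \
    -H 'anthropic-version: 2026-10-21' \
    -H "Authorization: Bearer $ANTHROPIC_API_KEY" \
    --data-urlencode "date=$1" \
    --data-urlencode 'group_by[]=product'
}

# Usage (illustrative date): connector_usage_by_product 2026-06-15
```

Swapping `product` for `user_id` or `rbac_group_id` gives the per-member or per-group breakdown.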

### Query parameters

- `date: optional string`

  UTC date in YYYY-MM-DD format. The day to get connector usage for; must be no earlier than 2026-01-01. Data is typically available with a 1-day lag (the lag varies by query, and the error for a too-recent date names the latest available day) and may be revised by a few percent over the following days.

  format: date

- `ending_date: optional string`

  UTC date in YYYY-MM-DD format. End of the date range (exclusive); only valid with `starting_date`, and at most 366 days after it. Data is typically available with a 1-day lag (the lag varies by query, and the error for a too-recent date names the latest available day), so this value can be at most today. When omitted, it defaults to today; the default is resolved once when the first page is served and reused for the rest of the pagination sequence.

  format: date

- `"filter[]": optional array of string`

  Filters in the form `dimension:value`, e.g. `filter[]=rbac_group_id:{id}`. Repeat the parameter to combine filters: values for the same dimension are combined with OR, and different dimensions are combined with AND. An unsupported dimension returns 400. At most 100 entries. Supported dimensions on this endpoint and their value forms:

  - `connector_name`: matches case-insensitively. A display name such as 'GitHub MCP' also matches its normalized stored form ('github'). For rows whose `connector_name` is an opaque connector id, the connector's display name (`connector_display_name`) also matches.

  - `product`: one of `chat_cowork_unified`, `chat`, `claude_code`, `cowork`, or `office_agent`. `chat_cowork_unified` is accepted only where Chat and Cowork unified is available.

  - `rbac_group_id`: the tagged id (`rbac_group_...`, as emitted in responses and by the spend-limits API) or a bare group UUID. Matches users who held the group at any point during each covered UTC day (time-of-usage attribution).

  - `user_id`: a tagged user id (`user_...`), as emitted in responses.

  maxItems: 100

- `"group_by[]": optional array of BetaAnalyticsConnectorGroupBy`

  Dimensions to break results out by (e.g. `group_by[]=user_id`). Supported on this endpoint: `product`, `rbac_group_id`, `user_id`. An unsupported dimension returns 400. Grouped rows carry the requested dimension values as additional fields and paginate via `next_page`, like ungrouped responses. `rbac_group_id` attributes a user to every group they held at any point during each covered UTC day, so grouped rows are not an exclusive partition and can sum to more than the org-level totals. At most 100 entries.

  maxItems: 100

  - `"product"`

  - `"rbac_group_id"`

  - `"user_id"`

- `limit: optional number`

  Number of results per page (1-1000, default 100).

  minimum: 1, maximum: 1000

- `order: optional BetaAnalyticsOrder`

  Sort direction: `asc` or `desc`. Applies to `order_by`, or to the endpoint's default sort field when `order_by` is omitted. Defaults to `asc` for the default sort field and to `desc` when `order_by` names a metric (a top-N ranking).

  - `"asc"`

  - `"desc"`

- `order_by: optional string`

  Sort field; defaults to `connector_name`. Supported on this endpoint: `connector_name`, `distinct_user_count`, `read_call_count`, `unclassified_call_count`, `write_call_count`. An unsupported value returns 400. Sending `order_by=connector_name` explicitly, or sending `order` without `order_by`, returns 400 if the request also has `group_by[]` or a filter on `product`, `rbac_group_id`, or `user_id`. Sorting by `read_call_count`, `write_call_count`, or `unclassified_call_count` returns 400 when the requested dates include a day before 2026-05-29.

- `page: optional string`

  Opaque cursor from a previous response's `next_page` field.

- `starting_date: optional string`

  UTC date in YYYY-MM-DD format. Start of a date range (inclusive); must be no earlier than 2026-01-01. Use either `date` or `starting_date`, not both.

  Enables rollup mode, which returns one row per entity aggregated over the whole range. Addable counters are summed across days. A distinct count is never summed where summing could double-count: its range value is recomputed exactly over the window, approximated (typical error under 2%), or null. The creation-event counts, whose per-day values cannot overlap, are reported as a per-day sum that is itself exact. Each field's own description says which rule applies.

  Data is typically available with a 1-day lag (the lag varies by query, and the error for a too-recent date names the latest available day) and may be revised by a few percent over the following days.

  format: date
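
The parameters above can be combined as in this sketch, which shows a top-N ranking over a date range and a filter that mixes OR and AND. The function names (`connectors_get`, `top_connectors`, `github_or_atlassian_in_claude_code`) are hypothetical, the dates are illustrative, and `ANTHROPIC_API_KEY` is assumed to be set.

```bash
# Hypothetical wrapper: each argument is one name=value query parameter.
# Assumes ANTHROPIC_API_KEY is set to a key with the read:analytics scope.
connectors_get() {
  local pair count=$#
  # Append "--data-urlencode <pair>" for each argument, then drop the originals.
  for pair in "$@"; do
    set -- "$@" --data-urlencode "$pair"
  done
  shift "$count"
  curl -sS -G https://api.anthropic.com/v1/organizations/analytics/connectors \
    -H 'anthropic-version: 2026-10-21' \
    -H "Authorization: Bearer $ANTHROPIC_API_KEY" \
    "$@"
}

# Hypothetical: rollup over [start, end), ranked by distinct users.
# order is omitted because it defaults to desc when order_by names a metric.
top_connectors() {
  connectors_get "starting_date=$1" "ending_date=$2" \
    'order_by=distinct_user_count' "limit=$3"
}

# Hypothetical: (github OR atlassian) AND product claude_code, for one day.
github_or_atlassian_in_claude_code() {
  connectors_get "date=$1" \
    'filter[]=connector_name:github' \
    'filter[]=connector_name:atlassian' \
    'filter[]=product:claude_code'
}

# Usage: top_connectors 2026-06-01 2026-07-01 10
# Usage: github_or_atlassian_in_claude_code 2026-06-15
```

Because `ending_date` is exclusive, the first usage line covers June 1 through June 30. The filtered request sends no `order`, since `order` without `order_by` returns 400 alongside a `product` filter.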

### Headers

- `"anthropic-version": optional string`

  The version of the Claude API you want to use.

  Read more in [versioning and version history](https://platform.claude.com/docs/en/api/versioning?sdk=http).

### Returns

- `data: array of BetaAnalyticsConnectorActivity`

  - `chat_metrics: BetaAnalyticsConnectorChatMetrics`

    Claude.ai activity metrics for a single connector on a given day.

    - `distinct_conversation_connector_used_count: number or null`

      Number of distinct conversations in which the connector was used. Approximate (typical error <2%) in date-range mode. Null on aggregated rows where a distinct count cannot be computed.

  - `claude_code_metrics: BetaAnalyticsConnectorClaudeCodeMetrics`

    Claude Code activity metrics for a single connector on a given day.

    - `distinct_session_connector_used_count: number or null`

      Number of distinct Claude Code sessions in which the connector was used. Approximate (typical error <2%) in date-range mode. Null on aggregated rows where a distinct count cannot be computed.

  - `connector_display_name: string or null`

    Human-readable display name for rows whose `connector_name` is an opaque connector id rather than a readable name, resolved at request time from the organization's connectors (including connectors that have since been removed). `connector_name` remains the row's stable key for sorting and pagination, and `filter[]=connector_name:{value}` also matches these rows by display name. Display names are not unique, and the same connector's claude.ai usage can appear under a separate row with a readable `connector_name`.

    Null when `connector_name` is already a readable name, when the id cannot be resolved to one of the organization's connectors, or when display-name resolution is not enabled for this organization.

  - `connector_name: string`

    Name of the connector. Some rows carry an opaque connector id here instead of a readable name; `connector_display_name` holds the resolved name for those rows.

  - `cowork_metrics: BetaAnalyticsConnectorCoworkMetrics`

    Cowork activity metrics for a single connector on a given day.

    - `distinct_session_connector_used_count: number or null`

      Number of distinct Cowork sessions in which the connector was used. Approximate (typical error <2%) in date-range mode. Null on aggregated rows where a distinct count cannot be computed.

  - `distinct_user_count: number`

    Number of distinct users who used the connector on the requested day or, in date-range mode, over the requested window. The date-range value is recomputed as an exact distinct count over the window, never a sum of per-day values.

  - `individual_auth_distinct_user_count: number or null`

    Number of distinct users whose use of this connector on the requested day ran on their own individual credential, connected through their own consent flow. Companion bucket to `managed_auth_distinct_user_count`, whose description gives the measurement, attribution, and null rules for both fields. Users whose requests used no stored credential count in neither bucket.

  - `managed_auth_distinct_user_count: number or null`

    Number of distinct users whose use of this connector on the requested day ran on Enterprise Managed Auth (an organization-managed credential provisioned through the organization's identity provider), read from the token record each request used.

    Null, never 0, in any of these cases: managed-auth reporting is not enabled for the organization; the value cannot be attributed to the row; no credentialed requests and no managed-token mint events (a managed credential being provisioned for a user's use of the connector) were observed that day; or the day predates 2026-07-01, the first day the backing data exists (forward-only data, no backfill).

    When credentialed requests or mint events were observed and attributed, both managed-auth fields populate, reporting 0 for a bucket with no users. The two counts are independent, not a partition: a user whose requests that day used both kinds of credential counts in both. Mint events carry user attribution but not surface attribution, so they count as observed auth activity on `user_id` and `rbac_group_id` cuts (attributed to the user the credential was provisioned for) but never on a cut that references `product` (group or filter).

    In date-range rollup mode (`starting_date`/`ending_date`), when the whole window starts on or after 2026-07-01, both fields are computed exactly over the window as distinct users with at least one qualifying day, and the null-versus-0 and mint-event rules apply to the window in place of the day. A range starting earlier reports every managed-auth field as null, never a partial-window value.

  - `office_metrics: BetaAnalyticsConnectorOfficeMetrics`

    Office Agent activity metrics for a single connector on a given day, broken out by Office product.

    - `excel: BetaAnalyticsConnectorOfficeProductMetrics`

      Office Agent activity metrics for a single connector on a given day within one Office product.

      - `distinct_session_connector_used_count: number or null`

        Number of distinct Office Agent sessions in which the connector was used. Approximate (typical error <2%) in date-range mode. Null on aggregated rows where a distinct count cannot be computed.

    - `outlook: BetaAnalyticsConnectorOfficeProductMetrics`

      Office Agent activity metrics for a single connector on a given day within one Office product.

    - `powerpoint: BetaAnalyticsConnectorOfficeProductMetrics`

      Office Agent activity metrics for a single connector on a given day within one Office product.

    - `word: BetaAnalyticsConnectorOfficeProductMetrics`

      Office Agent activity metrics for a single connector on a given day within one Office product.

  - `read_call_count: number or null`

    Number of connector tool calls on the requested day whose trusted read-only annotation marked them read-only. Counts calls, not distinct users. Every call recorded on a classified surface lands in exactly one of `read_call_count`, `write_call_count`, or `unclassified_call_count`, so the three sum to the day's classified calls.

    Classification is forward-only per surface: claude.ai from 2026-06-01, Claude Code from 2026-05-30, Claude in Office from 2026-05-29, and Cowork from 2026-06-02 (calls from Cowork clients that predate annotation forwarding land in `unclassified_call_count`). Null, never 0, when the value cannot be stated: the read/write split is not enabled for this organization, or the day predates 2026-05-29.

    For a date-range total, sum the per-day values, but treat a window that extends before 2026-05-29 as null rather than summing only its covered days. Date-range rollup mode (`starting_date`/`ending_date`) applies both rules server-side.

  - `unclassified_call_count: number or null`

    Number of connector tool calls on the requested day with no trusted read-only annotation. The annotation is optional in the MCP spec and is discarded when connector access controls are active, so unclassified calls are common. Compared with the read and write counts, this field shows how much of the day's classified activity the read/write split actually covers. Counts calls, not distinct users. One of the three call-classification buckets; see `read_call_count` for the per-surface data-start dates, null conditions, and date-range guidance.

  - `write_call_count: number or null`

    Number of connector tool calls on the requested day whose trusted read-only annotation marked them not read-only. Call count, not distinct users. One of the three call-classification buckets; see `read_call_count` for the per-surface data-start dates, null conditions, and date-range guidance.

  - `chat_cowork_unified_metrics: optional BetaAnalyticsConnectorChatCoworkUnifiedMetrics or null`

    Connector use recorded while members had Chat and Cowork unified (Cowork's features inside claude.ai chat) turned on, split into chat conversations and Cowork sessions. A count is null in date-range mode where it cannot be computed. Omitted from the response where Chat and Cowork unified is not available.

    - `chat: BetaAnalyticsConnectorChatCoworkUnifiedChatMetrics`

      A connector's use in chat conversations recorded while members had
      Chat and Cowork unified turned on.

      - `distinct_conversation_connector_used_count: number or null`

        Same measure as `chat_metrics.distinct_conversation_connector_used_count`, for activity recorded while members had Chat and Cowork unified turned on. Approximate (typical error <2%) in date-range mode. Null on aggregated rows where a distinct count cannot be computed.

    - `sessions: BetaAnalyticsConnectorChatCoworkUnifiedSessionsMetrics`

      A connector's use in Cowork sessions recorded while members had
      Chat and Cowork unified turned on.

      - `distinct_session_connector_used_count: number or null`

        Same measure as `cowork_metrics.distinct_session_connector_used_count`, for activity recorded while members had Chat and Cowork unified turned on. Approximate (typical error <2%) in date-range mode. Null on aggregated rows where a distinct count cannot be computed.

  - `product: optional string or null`

    Product that produced this row's activity: one of `chat`, `claude_code`, `cowork`, `office_agent`, or `chat_cowork_unified` (Chat and Cowork unified). These are the canonical Cost & Usage product names; an `office_agent` row's per-surface breakdown is in its `office_metrics`. Present only when the request grouped by `product`.

    On `/plugins`, only `cowork`, `claude_code`, and `chat_cowork_unified` occur (the only surfaces with plugin attribution). On `/artifacts`, only `chat`, `claude_code`, `cowork`, and `chat_cowork_unified` occur (the surfaces that create artifacts). `/apps/chat/projects` does not support the product dimension (a `product` entry in `group_by[]` or `filter[]` there is rejected).

  - `rbac_group_id: optional string or null`

    Tagged RBAC group identifier (`rbac_group_...`), matching the spend-limits API spelling. Present only when the request grouped by `rbac_group_id`.

  - `rbac_group_name: optional string or null`

    Resolved RBAC group display name, alongside `rbac_group_id` when name resolution is available. Null if the group has been deleted or its name could not be resolved; `rbac_group_id` remains the stable key.

  - `user_id: optional string or null`

    Tagged user identifier (e.g. `user_...`). Present only when the request grouped by `user_id`.

- `next_page: string or null`

  Opaque cursor for the next page, or null if there are no more results. Pass it as the `page` query parameter.
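
The call-count fields above distinguish null ("cannot be stated") from 0, so client-side arithmetic should propagate null. A minimal sketch of one way to do that follows. The helpers `sum_or_null` and `split_coverage_pct` are hypothetical, the numbers are made up, and the sketch assumes you pass one value for every day in the window.

```bash
# Hypothetical helper: sum per-day counts, returning null if any value is null.
# Assumes one argument per day, each a non-negative integer or the word null.
sum_or_null() {
  local total=0 value
  for value in "$@"; do
    if [ "$value" = null ]; then
      echo null
      return 0
    fi
    total=$((total + value))
  done
  echo "$total"
}

# Hypothetical helper: whole-number percent of calls labeled read or write.
# Arguments: read_call_count write_call_count unclassified_call_count
split_coverage_pct() {
  local total
  total=$(sum_or_null "$1" "$2" "$3")
  # No ratio can be stated when a bucket is null or no calls were recorded.
  if [ "$total" = null ] || [ "$total" -eq 0 ]; then
    echo null
    return 0
  fi
  echo $(( ($1 + $2) * 100 / total ))
}

sum_or_null 12 30 8          # prints 50
sum_or_null 12 null 8        # prints null
split_coverage_pct 30 10 60  # prints 40
```

Do not sum distinct counts such as `distinct_user_count` this way; request the range with `starting_date` so the server recomputes them over the window.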

### Example

```bash
# ANTHROPIC_API_KEY must hold a key with the read:analytics scope.
curl https://api.anthropic.com/v1/organizations/analytics/connectors \
    -H 'anthropic-version: 2026-10-21' \
    -H "Authorization: Bearer $ANTHROPIC_API_KEY"
```

#### Response (200)

```json
{
  "data": [
    {
      "chat_metrics": {
        "distinct_conversation_connector_used_count": 0
      },
      "claude_code_metrics": {
        "distinct_session_connector_used_count": 0
      },
      "connector_display_name": "connector_display_name",
      "connector_name": "connector_name",
      "cowork_metrics": {
        "distinct_session_connector_used_count": 0
      },
      "distinct_user_count": 0,
      "individual_auth_distinct_user_count": 0,
      "managed_auth_distinct_user_count": 0,
      "office_metrics": {
        "excel": {
          "distinct_session_connector_used_count": 0
        },
        "outlook": {
          "distinct_session_connector_used_count": 0
        },
        "powerpoint": {
          "distinct_session_connector_used_count": 0
        },
        "word": {
          "distinct_session_connector_used_count": 0
        }
      },
      "read_call_count": 0,
      "unclassified_call_count": 0,
      "write_call_count": 0,
      "chat_cowork_unified_metrics": {
        "chat": {
          "distinct_conversation_connector_used_count": 0
        },
        "sessions": {
          "distinct_session_connector_used_count": 0
        }
      },
      "product": "product",
      "rbac_group_id": "rbac_group_id",
      "rbac_group_name": "rbac_group_name",
      "user_id": "user_id"
    }
  ],
  "next_page": "next_page"
}
```
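
A response holds one page of rows, so a full export follows `next_page` until it is null. This sketch does that and prints a short summary per row. The functions `fetch_all_connector_rows` and `summarize_rows` are hypothetical; the sketch assumes `jq` is installed and `ANTHROPIC_API_KEY` is set.

```bash
# Hypothetical helper: print every row for one UTC day, one JSON object per line.
# Assumes jq is installed and ANTHROPIC_API_KEY is set.
fetch_all_connector_rows() {
  local day="$1" cursor='' body
  while :; do
    set -- --data-urlencode "date=$day" --data-urlencode 'limit=1000'
    if [ -n "$cursor" ]; then
      set -- "$@" --data-urlencode "page=$cursor"
    fi
    # -f makes curl exit non-zero on HTTP errors such as a 400.
    body=$(curl -fsS -G \
      https://api.anthropic.com/v1/organizations/analytics/connectors \
      -H 'anthropic-version: 2026-10-21' \
      -H "Authorization: Bearer $ANTHROPIC_API_KEY" \
      "$@") || return 1
    printf '%s\n' "$body" | jq -c '.data[]'
    # A null next_page yields an empty cursor, which ends the loop.
    cursor=$(printf '%s\n' "$body" | jq -r '.next_page // empty')
    [ -n "$cursor" ] || break
  done
}

# Hypothetical helper: tab-separated key, label, users, managed-auth users.
# jq's // replaces null but keeps 0, so the null-versus-0 distinction survives.
summarize_rows() {
  jq -r '[.connector_name,
          (.connector_display_name // .connector_name),
          .distinct_user_count,
          (.managed_auth_distinct_user_count // "n/a")] | @tsv'
}

# Usage (illustrative date): fetch_all_connector_rows 2026-07-15 | summarize_rows
```

The summary keeps `connector_name` as its first column because it is the row's stable key, while display names are not unique.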