---
title: Connectors
url: https://platform.claude.com/docs/en/api/beta/organization/connectors
---

# Connectors

## List Connectors

**GET** `/v1/organizations/connectors`

List the organization's Connectors, the most recently added first.

A Connector is a remote MCP server added to the organization for its members. It can
be added from the connector directory in claude.ai, as a custom connector by URL, by
approving a Connector Request, or by Anthropic (see `created_by`). Removed connectors
are not listed. `enabled` is the owner's on/off switch, and `tool_policies` holds the
most permissive setting the owner lets members choose for each tool, with `*` as the
connector-wide default. To see what each RBAC Role grants for a connector, use the
List Connector RBAC Roles endpoint.

**Accepted credentials:** an Admin API key with the `read:connectors` or `read:org_audit` scope, or a Compliance Access Key with the `read:compliance_org_data` scope. The `read:compliance_org_data` scope is accepted only while the Compliance API is enabled.

Every request must include the beta header `anthropic-beta: ce-connectors-2026-09-16`. A request without it returns `404`, exactly as if the endpoint did not exist. The Connectors API is in beta and is available to Claude Enterprise organizations only. It is not available to Claude Platform (Claude Console) organizations, or to organizations with HIPAA readiness enabled.

### Query parameters

- `"created_at[gt]": optional string`

  Only connectors whose `created_at` is after this RFC 3339 timestamp. Can be combined with the other `created_at` bounds.

  format: date-time

- `"created_at[gte]": optional string`

  Only connectors whose `created_at` is at or after this RFC 3339 timestamp. Can be combined with the other `created_at` bounds.

  format: date-time

- `"created_at[lt]": optional string`

  Only connectors whose `created_at` is before this RFC 3339 timestamp. Can be combined with the other `created_at` bounds.

  format: date-time

- `"created_at[lte]": optional string`

  Only connectors whose `created_at` is at or before this RFC 3339 timestamp. Can be combined with the other `created_at` bounds.

  format: date-time

- `"directory_connector_ids[]": optional array of string`

  Only connectors added from these directory listings (prefixed `mcpd_`); at most 100.

- `enabled: optional boolean`

  Only connectors whose `enabled` switch has this value.

- `installation_source: optional "custom" or "directory"`

  Only connectors added this way: `directory` or `custom`.

  - `"custom"`

  - `"directory"`

- `limit: optional number`

  Page size; default 20, max 100.

  default: 20, minimum: 1, maximum: 100

- `organization_id: optional string`

  A `read:compliance_org_data` or `read:org_audit` key created for all of a parent organization's linked organizations can use this parameter to read a child organization of that parent instead of the organization the key was created in. Give the child organization's UUID or its `org_`-prefixed ID. A value that is neither returns a 400; an organization that is not a child of the key's parent, or where the Connectors API is not available, returns a 404.

  Any other key may pass only its own organization's ID here; another organization returns a 404. A key with no organization of its own must always pass `organization_id`.

- `page: optional string`

  Opaque cursor from a previous response's `next_page`.
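
A minimal sketch of combining these filters, listing enabled directory connectors added within a time window. The helper name `list_enabled_between` is hypothetical. The sketch assumes that filters narrow the result together and that booleans are sent as the literal `true` or `false`.

```bash
# Hypothetical helper: list enabled directory connectors added in [$1, $2).
# Assumes filters combine with AND and booleans are sent as `true`/`false`.
list_enabled_between() {
    # -G sends the --data-urlencode pairs as the query string, and
    # --globoff keeps curl from treating [ and ] as URL glob syntax.
    curl --silent --show-error --globoff -G \
        https://api.anthropic.com/v1/organizations/connectors \
        --data-urlencode "created_at[gte]=$1" \
        --data-urlencode "created_at[lt]=$2" \
        --data-urlencode 'enabled=true' \
        --data-urlencode 'installation_source=directory' \
        --data-urlencode 'limit=100' \
        -H 'anthropic-version: 2026-10-21' \
        -H 'anthropic-beta: ce-connectors-2026-09-16' \
        -H "Authorization: Bearer $ANTHROPIC_API_KEY"
}
```

For example, `list_enabled_between 2026-01-01T00:00:00Z 2026-02-01T00:00:00Z` covers January 2026. Pairing `[gte]` with `[lt]` lets consecutive windows share a boundary without overlapping.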

### Headers

- `"anthropic-beta": array of AnthropicBeta`

  This endpoint is in beta: requests must send `ce-connectors-2026-09-16` in this header.

  - `string`

  - `"computer-use-2024-10-22"`

  - `"computer-use-2025-01-24"`

  - `"output-128k-2025-02-19"`

  - `"mcp-client-2025-04-04"`

  - `"mcp-client-2025-11-20"`

  - `"dev-full-thinking-2025-05-14"`

  - `"interleaved-thinking-2025-05-14"`

  - `"code-execution-2025-05-22"`

  - `"context-1m-2025-08-07"`

  - `"context-management-2025-06-27"`

  - `"model-context-window-exceeded-2025-08-26"`

  - `"fast-mode-2026-02-01"`

  - `"output-300k-2026-03-24"`

  - `"user-profiles-2026-03-24"`

  - `"user-profiles-2026-08-18"`

  - `"user-profiles-2026-09-04"`

  - `"advisor-tool-2026-03-01"`

  - `"managed-agents-2026-04-01"`

  - `"dreaming-2026-04-21"`

  - `"thinking-token-count-2026-05-13"`

  - `"server-side-fallback-2026-06-01"`

  - `"server-side-fallback-2026-07-01"`

  - `"fallback-credit-2026-06-01"`

  - `"fallback-credit-2026-07-01"`

  - `"agent-memory-2026-07-22"`

  - `"mid-conversation-tool-changes-2026-07-01"`

  - `"compact-2026-01-12"`

  - `"computer-use-2025-11-24"`

  - `"mcp-tunnels-2026-06-22"`

  - `"structured-outputs-2025-11-13"`

  - `"task-budgets-2026-03-13"`

  - `"thinking-display-updates-2026-08-18"`

  - `"mid-conversation-output-config-2026-07-01"`

  - `"thinking-binding-controls-2026-08-01"`

  - `"mid-conversation-system-clear-at-2026-08-21"`

  - `"compact-2026-09-04"`

  - `"inline-tools-2026-09-15"`

  - `"mcp-client-2026-09-15"`

  - `"ce-plugins-2026-09-01"`

  - `"spend-limit-reads-2026-09-26"`

  - `"telemetry-destinations-2026-08-11"`

  - `"webhooks-2026-10-07"`

  - `"admin-user-sign-out-2026-10-08"`

  - `"message-threads-2026-08-12"`

  - `"analytics-usage-cost-2026-08-24"`

  - `"experimental-claude-tag-2026-10-21"`

  - `"admin-ip-allowlist-2026-10-22"`

  - `"ce-claude-code-managed-settings-2026-10-06"`

  - `"ce-connectors-2026-09-16"`

  - `"ce-project-tags-2026-10-09"`

  - `"efs-2026-10-01"`

  - `"google-managed-data-controls-2026-09-01"`

  - `"mcp-client-2026-11-21"`

  - `"platform-efs-attestation-2026-11-05"`

  - `"resumption-2026-10-08"`

  - `"thinking-display-titles-2026-12-01"`

  - `"user-profiles-billing-2026-10-01"`

### Returns

- `data: array of BetaConnector`

  - `type: "connector"`

    Object type. Always `connector`.

    default: connector

  - `id: string`

    Tagged ID of the connector (`mcpsrv_` prefix).

  - `created_at: string`

    RFC 3339 datetime string: when the organization added the connector.

    format: date-time

  - `created_by: BetaConnectorUserActor or BetaConnectorAPIActor or BetaConnectorSystemActor or null`

    Who added the connector: a `user_actor` for a member, an `api_actor` for an Admin API key, or a `system_actor` for an automated Anthropic process (see its `service`). The value is null when the creator is not known, which happens in two cases: the connector is at the URL of one of the default connectors Anthropic adds to organizations and was added before 2026-07-01 UTC, so either Anthropic or a member may have added it; or, rarely, it was added by an account that no longer exists. A `user_actor`'s `name` and `email_address` are null once the person has left the organization or deleted their account.

    - `BetaConnectorUserActor object`

      A member of the organization, by identity only: their user ID, name and
      email address.

      - `type: "user_actor"`

        Actor type. Always `user_actor`.

        default: user_actor

      - `email_address: string or null`

        The member's email address; null if the account was deleted.

      - `name: string or null`

        The member's full name; null if not set or the account was deleted.

      - `user_id: string`

        Tagged ID of the user (`user_` prefix).

    - `BetaConnectorAPIActor object`

      The Admin API key that acted, identified by its ID.

      - `type: "api_actor"`

        Actor type. Always `api_actor`.

        default: api_actor

      - `api_key_id: string`

        Tagged ID of the API key (`apikey_` prefix).

    - `BetaConnectorSystemActor object`

      An automated Anthropic process, acting without a member or an API key.

      - `type: "system_actor"`

        Actor type. Always `system_actor`.

        default: system_actor

      - `service: string or null`

        Which Anthropic process acted: `default-connectors`, which adds an organization's default connectors, or `connector-migration`, which turned the organization's earlier Google integrations (Gmail, Google Calendar, Google Drive) into connectors. Always set on a Connector.

  - `directory_connector: BetaDirectoryConnector or null`

    The directory listing the connector was added from; null for a custom connector.

    - `type: "directory_connector"`

      Object type. Always `directory_connector`.

      default: directory_connector

    - `id: string`

      Tagged ID of the directory listing (`mcpd_` prefix). The same for every organization; distinct from the `mcpsrv_` ID an organization's enabled connector has.

    - `description: string or null`

      The listing's one-line description; null when the listing gives none, or once delisted.

    - `directory_url: string or null`

      The listing's page in the connector directory on claude.ai; null when the listing has no page yet, or once delisted.

    - `name: string or null`

      The listing's display name as members see it; once the directory no longer lists the connector, the last name the directory gave it, or null.

    - `url: string or null`

      The origin (`scheme://host[:port]`) of the server's URL, never its path or query; null when the listing has no fixed URL (none, or one chosen at enable time), or once delisted.

  - `enabled: boolean`

    The owner's on/off switch: false exactly when `tool_policies` has a `*` entry of `blocked`.

  - `installation_source: "custom" or "directory"`

    `directory` when added from a directory listing, otherwise `custom`.

    - `"custom"`

    - `"directory"`

  - `managed_auth: boolean`

    Whether managed sign-in through the organization's identity provider is on.

  - `name: string or null`

    Display name; null when it cannot currently be read.

  - `tool_policies: array of BetaConnectorToolPolicy`

    The most permissive setting the owner lets members choose for each tool. A tool without its own entry falls under the `*` entry, and is unrestricted when there is none. `*` comes first, then entries ordered by `tool_name`, each name appearing once.

    - `max_permission: "allow" or "ask" or "blocked"`

      The most permissive setting a member may choose for the tool: `allow` (Claude calls it without asking), `ask` (the member approves each call) or `blocked` (the tool cannot be used).

      - `"allow"`

      - `"ask"`

      - `"blocked"`

    - `tool_name: string`

      The tool's name, or `*` for the connector-wide default.

  - `updated_at: string`

    RFC 3339 datetime string: when the connector's name, URL or other settings last changed. Setting a tool restriction alone does not change it.

    format: date-time

  - `updated_by: BetaConnectorUserActor or BetaConnectorAPIActor or null`

    Who last changed the connector's own settings; null if no one has changed them yet, or when the last change was Anthropic's. A `user_actor`'s `name` and `email_address` follow the same rule as on `created_by`.

    - `BetaConnectorUserActor object`

      A member of the organization, by identity only: their user ID, name and
      email address.

    - `BetaConnectorAPIActor object`

      The Admin API key that acted, identified by its ID.

  - `url: string or null`

    The origin (`scheme://host[:port]`) of the connector's URL, never its path or query; null when the stored URL has no publishable origin.

- `next_page: string or null`

  Token to pass as `page` in the next request to retrieve the next page of data.
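
A minimal sketch of paging through every connector by feeding `next_page` back as `page`. The helper name `fetch_all_connectors` is hypothetical, and the sketch assumes a null `next_page` marks the last page. It extracts the cursor with `sed` only to avoid depending on a JSON tool.

```bash
# Hypothetical helper: print each page's JSON body until no cursor remains.
# Assumes `next_page` is null on the last page.
fetch_all_connectors() {
    page=''
    while :; do
        # Send `page` only once a cursor has been received.
        if [ -n "$page" ]; then
            set -- --data-urlencode "page=$page"
        else
            set --
        fi
        body=$(curl --silent --show-error --fail -G \
            https://api.anthropic.com/v1/organizations/connectors \
            --data-urlencode 'limit=100' "$@" \
            -H 'anthropic-version: 2026-10-21' \
            -H 'anthropic-beta: ce-connectors-2026-09-16' \
            -H "Authorization: Bearer $ANTHROPIC_API_KEY") || return 1
        printf '%s\n' "$body"
        # Matches only a string value, so a null cursor leaves `page` empty.
        page=$(printf '%s\n' "$body" |
            sed -n 's/.*"next_page"[[:space:]]*:[[:space:]]*"\([^"]*\)".*/\1/p')
        [ -n "$page" ] || break
    done
}
```

The cursor is opaque, so the loop passes it back unchanged rather than parsing it.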

### Errors

Any method can also return the general [HTTP errors](https://platform.claude.com/docs/en/api/errors?sdk=http).

Each code below is the value of `error.details.error_code` in the response body.

- `too_many_connectors` (HTTP status 400)

  The organization has more connectors than this endpoint can list or, with the `enabled` filter, more connector tool restrictions than it can filter by. Retrying the same request will not help. The error message says whether listing without `enabled` will succeed.
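
A minimal sketch of branching on `error.details.error_code` in a failed response. The helper name `explain_list_error` and the messages it prints are hypothetical, and the sample body is an assumption trimmed to the one field being read.

```bash
# Hypothetical helper: suggest a next step from an error response body ($1).
explain_list_error() {
    # Pull the first `error_code` string out of the JSON body.
    code=$(printf '%s\n' "$1" |
        sed -n 's/.*"error_code"[[:space:]]*:[[:space:]]*"\([^"]*\)".*/\1/p' |
        head -n 1)
    case $code in
        too_many_connectors) echo 'do not retry unchanged; read the error message' ;;
        '') echo 'no error_code; see the general HTTP errors' ;;
        *) echo "unhandled error_code: $code" ;;
    esac
}

# Assumed sample body, reduced to the documented error.details.error_code path.
explain_list_error '{"error":{"details":{"error_code":"too_many_connectors"}}}'
# prints: do not retry unchanged; read the error message
```

When the message says listing without `enabled` works, one option is to drop the filter and check each connector's `enabled` field on the client.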

### Example

```bash
curl https://api.anthropic.com/v1/organizations/connectors \
    -H 'anthropic-version: 2026-10-21' \
    -H 'anthropic-beta: ce-connectors-2026-09-16' \
    -H "Authorization: Bearer $ANTHROPIC_API_KEY"
```

#### Response (200)

```json
{
  "data": [
    {
      "id": "id",
      "created_at": "2019-12-27T18:11:19.117Z",
      "created_by": {
        "email_address": "email_address",
        "name": "name",
        "type": "user_actor",
        "user_id": "user_id"
      },
      "directory_connector": {
        "id": "id",
        "description": "description",
        "directory_url": "directory_url",
        "name": "name",
        "type": "directory_connector",
        "url": "url"
      },
      "enabled": true,
      "installation_source": "custom",
      "managed_auth": true,
      "name": "name",
      "tool_policies": [
        {
          "max_permission": "allow",
          "tool_name": "tool_name"
        }
      ],
      "type": "connector",
      "updated_at": "2019-12-27T18:11:19.117Z",
      "updated_by": {
        "email_address": "email_address",
        "name": "name",
        "type": "user_actor",
        "user_id": "user_id"
      },
      "url": "url"
    }
  ],
  "next_page": "next_page"
}
```

## Get Connector

**GET** `/v1/organizations/connectors/{connector_id}`

Retrieve one of the organization's Connectors by ID.

A connector the organization has removed returns `404`.

**Accepted credentials:** an Admin API key with the `read:connectors` or `read:org_audit` scope, or a Compliance Access Key with the `read:compliance_org_data` scope. The `read:compliance_org_data` scope is accepted only while the Compliance API is enabled.

Every request must include the beta header `anthropic-beta: ce-connectors-2026-09-16`. A request without it returns `404`, exactly as if the endpoint did not exist. The Connectors API is in beta and is available to Claude Enterprise organizations only. It is not available to Claude Platform (Claude Console) organizations, or to organizations with HIPAA readiness enabled.
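
A minimal sketch of checking whether a connector is still present by looking only at the HTTP status. The helper name `connector_status` and the words it prints are hypothetical.

```bash
# Hypothetical helper: report whether connector $1 can be retrieved.
connector_status() {
    # Discard the body and capture only the status code.
    http_status=$(curl --silent --output /dev/null --write-out '%{http_code}' \
        "https://api.anthropic.com/v1/organizations/connectors/$1" \
        -H 'anthropic-version: 2026-10-21' \
        -H 'anthropic-beta: ce-connectors-2026-09-16' \
        -H "Authorization: Bearer $ANTHROPIC_API_KEY")
    case $http_status in
        200) echo 'present' ;;
        404) echo 'not found' ;;
        *) echo "unexpected status $http_status" ;;
    esac
}
```

A missing beta header also returns `404`, so the helper always sends it; otherwise a malformed request would look like a removed connector.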

### Path parameters

- `connector_id: string`

  ID of the Connector (prefixed `mcpsrv_`).

### Query parameters

- `organization_id: optional string`

  A `read:compliance_org_data` or `read:org_audit` key created for all of a parent organization's linked organizations can use this parameter to read a child organization of that parent instead of the organization the key was created in. Give the child organization's UUID or its `org_`-prefixed ID. A value that is neither returns a 400; an organization that is not a child of the key's parent, or where the Connectors API is not available, returns a 404.

  Any other key may pass only its own organization's ID here; another organization returns a 404. A key with no organization of its own must always pass `organization_id`.
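
A minimal sketch of reading a connector in a child organization. It assumes `ANTHROPIC_API_KEY` holds a key created for all of the parent's linked organizations; the helper name `get_child_connector` is hypothetical.

```bash
# Hypothetical helper: fetch connector $2 from child organization $1.
# Assumes the key was created for all of the parent's linked organizations.
get_child_connector() {
    # --write-out appends the status code so a 400 or 404 is easy to spot.
    curl --silent --show-error -G --write-out '\n%{http_code}\n' \
        "https://api.anthropic.com/v1/organizations/connectors/$2" \
        --data-urlencode "organization_id=$1" \
        -H 'anthropic-version: 2026-10-21' \
        -H 'anthropic-beta: ce-connectors-2026-09-16' \
        -H "Authorization: Bearer $ANTHROPIC_API_KEY"
}
```

Call it as `get_child_connector "$ORG_ID" "$CONNECTOR_ID"`, where `ORG_ID` is a placeholder for the child's UUID or `org_`-prefixed ID.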

### Headers

- `"anthropic-beta": array of AnthropicBeta`

  This endpoint is in beta: requests must send `ce-connectors-2026-09-16` in this header.

  - `string`

  - `"computer-use-2024-10-22"`

  - `"computer-use-2025-01-24"`

  - `"output-128k-2025-02-19"`

  - `"mcp-client-2025-04-04"`

  - `"mcp-client-2025-11-20"`

  - `"dev-full-thinking-2025-05-14"`

  - `"interleaved-thinking-2025-05-14"`

  - `"code-execution-2025-05-22"`

  - `"context-1m-2025-08-07"`

  - `"context-management-2025-06-27"`

  - `"model-context-window-exceeded-2025-08-26"`

  - `"fast-mode-2026-02-01"`

  - `"output-300k-2026-03-24"`

  - `"user-profiles-2026-03-24"`

  - `"user-profiles-2026-08-18"`

  - `"user-profiles-2026-09-04"`

  - `"advisor-tool-2026-03-01"`

  - `"managed-agents-2026-04-01"`

  - `"dreaming-2026-04-21"`

  - `"thinking-token-count-2026-05-13"`

  - `"server-side-fallback-2026-06-01"`

  - `"server-side-fallback-2026-07-01"`

  - `"fallback-credit-2026-06-01"`

  - `"fallback-credit-2026-07-01"`

  - `"agent-memory-2026-07-22"`

  - `"mid-conversation-tool-changes-2026-07-01"`

  - `"compact-2026-01-12"`

  - `"computer-use-2025-11-24"`

  - `"mcp-tunnels-2026-06-22"`

  - `"structured-outputs-2025-11-13"`

  - `"task-budgets-2026-03-13"`

  - `"thinking-display-updates-2026-08-18"`

  - `"mid-conversation-output-config-2026-07-01"`

  - `"thinking-binding-controls-2026-08-01"`

  - `"mid-conversation-system-clear-at-2026-08-21"`

  - `"compact-2026-09-04"`

  - `"inline-tools-2026-09-15"`

  - `"mcp-client-2026-09-15"`

  - `"ce-plugins-2026-09-01"`

  - `"spend-limit-reads-2026-09-26"`

  - `"telemetry-destinations-2026-08-11"`

  - `"webhooks-2026-10-07"`

  - `"admin-user-sign-out-2026-10-08"`

  - `"message-threads-2026-08-12"`

  - `"analytics-usage-cost-2026-08-24"`

  - `"experimental-claude-tag-2026-10-21"`

  - `"admin-ip-allowlist-2026-10-22"`

  - `"ce-claude-code-managed-settings-2026-10-06"`

  - `"ce-connectors-2026-09-16"`

  - `"ce-project-tags-2026-10-09"`

  - `"efs-2026-10-01"`

  - `"google-managed-data-controls-2026-09-01"`

  - `"mcp-client-2026-11-21"`

  - `"platform-efs-attestation-2026-11-05"`

  - `"resumption-2026-10-08"`

  - `"thinking-display-titles-2026-12-01"`

  - `"user-profiles-billing-2026-10-01"`

### Returns

- `BetaConnector object`

  A remote MCP server the organization has added. `enabled` is false exactly when
  `tool_policies` has a `*` entry of `blocked`, and `installation_source` is
  `directory` exactly when `directory_connector` is set.

  - `type: "connector"`

    Object type. Always `connector`.

    default: connector

  - `id: string`

    Tagged ID of the connector (`mcpsrv_` prefix).

  - `created_at: string`

    RFC 3339 datetime string: when the organization added the connector.

    format: date-time

  - `created_by: BetaConnectorUserActor or BetaConnectorAPIActor or BetaConnectorSystemActor or null`

    Who added the connector: a `user_actor` for a member, an `api_actor` for an Admin API key, or a `system_actor` for an automated Anthropic process (see its `service`). The value is null when the creator is not known, which happens in two cases: the connector is at the URL of one of the default connectors Anthropic adds to organizations and was added before 2026-07-01 UTC, so either Anthropic or a member may have added it; or, rarely, it was added by an account that no longer exists. A `user_actor`'s `name` and `email_address` are null once the person has left the organization or deleted their account.

    - `BetaConnectorUserActor object`

      A member of the organization, by identity only: their user ID, name and
      email address.

      - `type: "user_actor"`

        Actor type. Always `user_actor`.

        default: user_actor

      - `email_address: string or null`

        The member's email address; null if the account was deleted.

      - `name: string or null`

        The member's full name; null if not set or the account was deleted.

      - `user_id: string`

        Tagged ID of the user (`user_` prefix).

    - `BetaConnectorAPIActor object`

      The Admin API key that acted, identified by its ID.

      - `type: "api_actor"`

        Actor type. Always `api_actor`.

        default: api_actor

      - `api_key_id: string`

        Tagged ID of the API key (`apikey_` prefix).

    - `BetaConnectorSystemActor object`

      An automated Anthropic process, acting without a member or an API key.

      - `type: "system_actor"`

        Actor type. Always `system_actor`.

        default: system_actor

      - `service: string or null`

        Which Anthropic process acted: `default-connectors`, which adds an organization's default connectors, or `connector-migration`, which turned the organization's earlier Google integrations (Gmail, Google Calendar, Google Drive) into connectors. Always set on a Connector.

  - `directory_connector: BetaDirectoryConnector or null`

    The directory listing the connector was added from; null for a custom connector.

    - `type: "directory_connector"`

      Object type. Always `directory_connector`.

      default: directory_connector

    - `id: string`

      Tagged ID of the directory listing (`mcpd_` prefix). The same for every organization; distinct from the `mcpsrv_` ID an organization's enabled connector has.

    - `description: string or null`

      The listing's one-line description; null when the listing gives none, or once delisted.

    - `directory_url: string or null`

      The listing's page in the connector directory on claude.ai; null when the listing has no page yet, or once delisted.

    - `name: string or null`

      The listing's display name as members see it; once the directory no longer lists the connector, the last name the directory gave it, or null.

    - `url: string or null`

      The origin (`scheme://host[:port]`) of the server's URL, never its path or query; null when the listing has no fixed URL (none, or one chosen at enable time), or once delisted.

  - `enabled: boolean`

    The owner's on/off switch: false exactly when `tool_policies` has a `*` entry of `blocked`.

  - `installation_source: "custom" or "directory"`

    `directory` when added from a directory listing, otherwise `custom`.

    - `"custom"`

    - `"directory"`

  - `managed_auth: boolean`

    Whether managed sign-in through the organization's identity provider is on.

  - `name: string or null`

    Display name; null when it cannot currently be read.

  - `tool_policies: array of BetaConnectorToolPolicy`

    The most permissive setting the owner lets members choose for each tool. A tool without its own entry falls under the `*` entry, and is unrestricted when there is none. `*` comes first, then entries ordered by `tool_name`, each name appearing once.

    - `max_permission: "allow" or "ask" or "blocked"`

      The most permissive setting a member may choose for the tool: `allow` (Claude calls it without asking), `ask` (the member approves each call) or `blocked` (the tool cannot be used).

      - `"allow"`

      - `"ask"`

      - `"blocked"`

    - `tool_name: string`

      The tool's name, or `*` for the connector-wide default.

  - `updated_at: string`

    RFC 3339 datetime string: when the connector's name, URL or other settings last changed. Setting a tool restriction alone does not change it.

    format: date-time

  - `updated_by: BetaConnectorUserActor or BetaConnectorAPIActor or null`

    Who last changed the connector's own settings; null if no one has changed them yet, or when the last change was Anthropic's. A `user_actor`'s `name` and `email_address` follow the same rule as on `created_by`.

    - `BetaConnectorUserActor object`

      A member of the organization, by identity only: their user ID, name and
      email address.

    - `BetaConnectorAPIActor object`

      The Admin API key that acted, identified by its ID.

  - `url: string or null`

    The origin (`scheme://host[:port]`) of the connector's URL, never its path or query; null when the stored URL has no publishable origin.
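
A minimal sketch of turning `created_by` into a display label by switching on its `type`. The helper name `describe_creator`, its argument order, the labels and the sample IDs are all hypothetical. It assumes the fields were already extracted from the JSON, with null passed as an empty string.

```bash
# Hypothetical helper. $1: `type` (empty when `created_by` is null),
# $2: `user_id`, `api_key_id` or `service`, $3: `name` (empty when null).
describe_creator() {
    case ${1:-} in
        # `name` can be null, so fall back to the user ID.
        user_actor) echo "member ${3:-$2}" ;;
        api_actor) echo "API key $2" ;;
        system_actor) echo "Anthropic ($2)" ;;
        *) echo 'unknown' ;;
    esac
}

describe_creator user_actor user_example ''         # prints: member user_example
describe_creator system_actor default-connectors    # prints: Anthropic (default-connectors)
describe_creator ''                                 # prints: unknown
```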

### Example

```bash
curl "https://api.anthropic.com/v1/organizations/connectors/$CONNECTOR_ID" \
    -H 'anthropic-version: 2026-10-21' \
    -H 'anthropic-beta: ce-connectors-2026-09-16' \
    -H "Authorization: Bearer $ANTHROPIC_API_KEY"
```

#### Response (200)

```json
{
  "id": "id",
  "created_at": "2019-12-27T18:11:19.117Z",
  "created_by": {
    "email_address": "email_address",
    "name": "name",
    "type": "user_actor",
    "user_id": "user_id"
  },
  "directory_connector": {
    "id": "id",
    "description": "description",
    "directory_url": "directory_url",
    "name": "name",
    "type": "directory_connector",
    "url": "url"
  },
  "enabled": true,
  "installation_source": "custom",
  "managed_auth": true,
  "name": "name",
  "tool_policies": [
    {
      "max_permission": "allow",
      "tool_name": "tool_name"
    }
  ],
  "type": "connector",
  "updated_at": "2019-12-27T18:11:19.117Z",
  "updated_by": {
    "email_address": "email_address",
    "name": "name",
    "type": "user_actor",
    "user_id": "user_id"
  },
  "url": "url"
}
```

## Domain types

### Beta Connector

- `BetaConnector object`

  A remote MCP server the organization has added. `enabled` is false exactly when
  `tool_policies` has a `*` entry of `blocked`, and `installation_source` is
  `directory` exactly when `directory_connector` is set.

  - `type: "connector"`

    Object type. Always `connector`.

    default: connector

  - `id: string`

    Tagged ID of the connector (`mcpsrv_` prefix).

  - `created_at: string`

    RFC 3339 datetime string: when the organization added the connector.

    format: date-time

  - `created_by: BetaConnectorUserActor or BetaConnectorAPIActor or BetaConnectorSystemActor or null`

    Who added the connector: a `user_actor` for a member, an `api_actor` for an Admin API key, or a `system_actor` for an automated Anthropic process (see its `service`). The value is null when the creator is not known, which happens in two cases: the connector is at the URL of one of the default connectors Anthropic adds to organizations and was added before 2026-07-01 UTC, so either Anthropic or a member may have added it; or, rarely, it was added by an account that no longer exists. A `user_actor`'s `name` and `email_address` are null once the person has left the organization or deleted their account.

    - `BetaConnectorUserActor object`

      A member of the organization, by identity only: their user ID, name and
      email address.

      - `type: "user_actor"`

        Actor type. Always `user_actor`.

        default: user_actor

      - `email_address: string or null`

        The member's email address; null if the account was deleted.

      - `name: string or null`

        The member's full name; null if not set or the account was deleted.

      - `user_id: string`

        Tagged ID of the user (`user_` prefix).

    - `BetaConnectorAPIActor object`

      The Admin API key that acted, identified by its ID.

      - `type: "api_actor"`

        Actor type. Always `api_actor`.

        default: api_actor

      - `api_key_id: string`

        Tagged ID of the API key (`apikey_` prefix).

    - `BetaConnectorSystemActor object`

      An automated Anthropic process, acting without a member or an API key.

      - `type: "system_actor"`

        Actor type. Always `system_actor`.

        default: system_actor

      - `service: string or null`

        Which Anthropic process acted: `default-connectors`, which adds an organization's default connectors, or `connector-migration`, which turned the organization's earlier Google integrations (Gmail, Google Calendar, Google Drive) into connectors. Always set on a Connector.

  - `directory_connector: BetaDirectoryConnector or null`

    The directory listing the connector was added from; null for a custom connector.

    - `type: "directory_connector"`

      Object type. Always `directory_connector`.

      default: directory_connector

    - `id: string`

      Tagged ID of the directory listing (`mcpd_` prefix). The same for every organization; distinct from the `mcpsrv_` ID an organization's enabled connector has.

    - `description: string or null`

      The listing's one-line description; null when the listing gives none, or once delisted.

    - `directory_url: string or null`

      The listing's page in the connector directory on claude.ai; null when the listing has no page yet, or once delisted.

    - `name: string or null`

      The listing's display name as members see it; once the directory no longer lists the connector, the last name the directory gave it, or null.

    - `url: string or null`

      The origin (`scheme://host[:port]`) of the server's URL, never its path or query; null when the listing has no fixed URL (none, or one chosen at enable time), or once delisted.

  - `enabled: boolean`

    The owner's on/off switch: false exactly when `tool_policies` has a `*` entry of `blocked`.

  - `installation_source: "custom" or "directory"`

    `directory` when added from a directory listing, otherwise `custom`.

    - `"custom"`

    - `"directory"`

  - `managed_auth: boolean`

    Whether managed sign-in through the organization's identity provider is on.

  - `name: string or null`

    Display name; null when it cannot currently be read.

  - `tool_policies: array of BetaConnectorToolPolicy`

    The most permissive setting the owner lets members choose for each tool. A tool without its own entry falls under the `*` entry, and is unrestricted when there is none. `*` comes first, then entries ordered by `tool_name`, each name appearing once.

    - `max_permission: "allow" or "ask" or "blocked"`

      The most permissive setting a member may choose for the tool: `allow` (Claude calls it without asking), `ask` (the member approves each call) or `blocked` (the tool cannot be used).

      - `"allow"`

      - `"ask"`

      - `"blocked"`

    - `tool_name: string`

      The tool's name, or `*` for the connector-wide default.

  - `updated_at: string`

    RFC 3339 datetime string: when the connector's name, URL or other settings last changed. Setting a tool restriction alone does not change it.

    format: date-time

  - `updated_by: BetaConnectorUserActor or BetaConnectorAPIActor or null`

    Who last changed the connector's own settings; null if no one has changed them yet, or when the last change was Anthropic's. A `user_actor`'s `name` and `email_address` follow the same rule as on `created_by`.

    - `BetaConnectorUserActor object`

      A member of the organization, by identity only: their user ID, name and
      email address.

    - `BetaConnectorAPIActor object`

      The Admin API key that acted, identified by its ID.

  - `url: string or null`

    The origin (`scheme://host[:port]`) of the connector's URL, never its path or query; null when the stored URL has no publishable origin.

### Beta Connector API Actor

- `BetaConnectorAPIActor object`

  The Admin API key that acted, identified by its ID.

  - `type: "api_actor"`

    Actor type. Always `api_actor`.

    default: api_actor

  - `api_key_id: string`

    Tagged ID of the API key (`apikey_` prefix).

### Beta Connector Previously Removed Error Details

- `BetaConnectorPreviouslyRemovedErrorDetails object`

  - `error_code: "connector_previously_removed"`

### Beta Connector Requires Setup Error Details

- `BetaConnectorRequiresSetupErrorDetails object`

  - `error_code: "connector_requires_setup"`

  - `setup: "install_settings" or "oauth_client" or "organization_url" or 3 more`

    The input the connector needs: `url_choice`, a choice of URL; `organization_url`, an organization-specific URL; `oauth_client`, the organization's own OAuth client; `install_settings`, a choice of sign-in method or other install settings; `publisher_confirmation`, an owner's confirmation of its unverified publisher; `owner_account`, a signed-in owner's account. Values may be added, and any value means that an owner must enable the connector in claude.ai.

    - `"install_settings"`

    - `"oauth_client"`

    - `"organization_url"`

    - `"owner_account"`

    - `"publisher_confirmation"`

    - `"url_choice"`
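
A minimal sketch of mapping `setup` to a hint for an owner. The helper name `setup_hint` and the hint wording are hypothetical. Because values may be added, the default branch still directs the owner to claude.ai instead of failing.

```bash
# Hypothetical helper: describe what an owner must supply for `setup` value $1.
setup_hint() {
    case $1 in
        url_choice) need='a choice of URL' ;;
        organization_url) need='an organization-specific URL' ;;
        oauth_client) need="the organization's own OAuth client" ;;
        install_settings) need='a sign-in method or other install settings' ;;
        publisher_confirmation) need='confirmation of the unverified publisher' ;;
        owner_account) need="a signed-in owner's account" ;;
        # Values added later still mean an owner must enable it in claude.ai.
        *) need="other input ($1)" ;;
    esac
    echo "An owner must enable it in claude.ai; needs $need"
}

setup_hint url_choice
# prints: An owner must enable it in claude.ai; needs a choice of URL
```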

### Beta Connector System Actor

- `BetaConnectorSystemActor object`

  An automated Anthropic process, acting without a member or an API key.

  - `type: "system_actor"`

    Actor type. Always `system_actor`.

    default: system_actor

  - `service: string or null`

    Which Anthropic process acted: `default-connectors`, which adds an organization's default connectors, or `connector-migration`, which turned the organization's earlier Google integrations (Gmail, Google Calendar, Google Drive) into connectors. Always set on a Connector.

### Beta Connector Tool Policy

- `BetaConnectorToolPolicy object`

  The most permissive setting members may choose for one tool, set by an owner. The
  `*` entry applies to tools without their own entry.

  - `max_permission: "allow" or "ask" or "blocked"`

    The most permissive setting a member may choose for the tool: `allow` (Claude calls it without asking), `ask` (the member approves each call) or `blocked` (the tool cannot be used).

    - `"allow"`

    - `"ask"`

    - `"blocked"`

  - `tool_name: string`

    The tool's name, or `*` for the connector-wide default.
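
A minimal sketch of resolving the owner's limit for one tool from `tool_policies`. The helper name `max_permission_for`, the `tool_name=max_permission` argument format and the tool names are hypothetical.

```bash
# Hypothetical helper: $1 is the tool, the rest are tool_name=max_permission
# pairs in API order (`*` first).
max_permission_for() {
    tool=$1
    shift
    fallback=unrestricted   # used when neither the tool nor `*` has an entry
    for entry in "$@"; do
        name=${entry%=*}
        perm=${entry##*=}
        if [ "$name" = '*' ]; then
            fallback=$perm
        elif [ "$name" = "$tool" ]; then
            echo "$perm"
            return 0
        fi
    done
    echo "$fallback"
}

max_permission_for read_doc '*=ask' 'read_doc=allow'    # prints: allow
max_permission_for send_mail '*=ask' 'read_doc=allow'   # prints: ask
max_permission_for send_mail 'read_doc=allow'           # prints: unrestricted
```

The result reflects only the owner's limit; it does not account for what each RBAC Role grants.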

### Beta Connector Unavailable Error Details

- `BetaConnectorUnavailableErrorDetails object`

  - `error_code: "connector_unavailable"`

### Beta Connector User Actor

- `BetaConnectorUserActor object`

  A member of the organization, by identity only: their user ID, name and
  email address.

  - `type: "user_actor"`

    Actor type. Always `user_actor`.

    default: user_actor

  - `email_address: string or null`

    The member's email address; null if the account was deleted.

  - `name: string or null`

    The member's full name; null if not set or the account was deleted.

  - `user_id: string`

    Tagged ID of the user (`user_` prefix).

### Beta Directory Connector

- `BetaDirectoryConnector object`

  A connector's listing in the connector directory. It is embedded to identify a
  Connector Request, a Connector Request Block, or the listing a Connector was added
  from, and is not a resource of this API.

  - `type: "directory_connector"`

    Object type. Always `directory_connector`.

    default: directory_connector

  - `id: string`

    Tagged ID of the directory listing (`mcpd_` prefix). It is the same for every organization and is distinct from the `mcpsrv_` ID of an organization's enabled connector.

  - `description: string or null`

    The listing's one-line description; null when the listing gives none, or once delisted.

  - `directory_url: string or null`

    The listing's page in the connector directory on claude.ai; null when the listing has no page yet, or once delisted.

  - `name: string or null`

    The listing's display name as members see it. When the directory no longer lists the connector, this is the last name the directory gave it, or null.

  - `url: string or null`

    The origin (`scheme://host[:port]`) of the server's URL, never its path or query; null when the listing has no fixed URL (it has none, or one is chosen at enable time), or once delisted.
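Since `url` holds only an origin, a full server URL has to be reduced to the same form before the two can be compared. A minimal sketch follows; the helper `origin_of` and the sample URL are hypothetical, and how the API itself normalizes letter case or default ports is not covered here.

```bash
# Hypothetical helper: reduce a URL to scheme://host[:port].
# Assumption: the input contains "://". Case and default ports are left as-is.
origin_of() {
  scheme=${1%%://*}
  rest=${1#*://}
  # Cut at the first "/", "?" or "#" to drop the path, query and fragment.
  authority=${rest%%[/?#]*}
  # Drop any "user:password@" prefix.
  printf '%s://%s\n' "$scheme" "${authority##*@}"
}

origin_of 'https://mcp.example.com:8443/v1/sse?tenant=1'  # prints "https://mcp.example.com:8443"
```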

### Beta Too Many Connectors Error Details

- `BetaTooManyConnectorsErrorDetails object`

  - `error_code: "too_many_connectors"`

## Errors

### connector_previously_removed

HTTP status 400

- `error_code: "connector_previously_removed"`

  The organization enabled this connector earlier and has since removed it. Only an owner can enable it again, in claude.ai; doing so approves the Connector Request.

  - `details: BetaConnectorPreviouslyRemovedErrorDetails`

    - `error_code: "connector_previously_removed"`

### connector_requires_setup

HTTP status 400

- `error_code: "connector_requires_setup"`

  Enabling the connector needs input that can be given only in claude.ai's settings, so it cannot be enabled through this API. When an owner enables it in claude.ai, the Connector Request is approved.

  - `details: BetaConnectorRequiresSetupErrorDetails`

    - `error_code: "connector_requires_setup"`

    - `setup: "install_settings" or "oauth_client" or "organization_url" or 3 more`

      The input the connector needs: `url_choice`, a choice of URL; `organization_url`, an organization-specific URL; `oauth_client`, the organization's own OAuth client; `install_settings`, a choice of sign-in method or other install settings; `publisher_confirmation`, an owner's confirmation of its unverified publisher; `owner_account`, a signed-in owner's account. Values may be added, and any value means that an owner must enable the connector in claude.ai.

      - `"install_settings"`

      - `"oauth_client"`

      - `"organization_url"`

      - `"owner_account"`

      - `"publisher_confirmation"`

      - `"url_choice"`
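Because new `setup` values may be added, a client should keep a default branch. The sketch here turns a `setup` value into a message for an owner; the helper `describe_setup` and the message wording are assumptions.

```bash
# Hypothetical helper: describe what a connector_requires_setup error needs.
describe_setup() {
  case $1 in
    url_choice)             need='a choice of URL' ;;
    organization_url)       need='an organization-specific URL' ;;
    oauth_client)           need="the organization's own OAuth client" ;;
    install_settings)       need='a sign-in method or other install settings' ;;
    publisher_confirmation) need="an owner's confirmation of the unverified publisher" ;;
    owner_account)          need="a signed-in owner's account" ;;
    # Unrecognized values still mean an owner must act in claude.ai.
    *)                      need="additional setup ($1)" ;;
  esac
  printf 'Needs %s; an owner must enable it in claude.ai.\n' "$need"
}

describe_setup url_choice  # prints "Needs a choice of URL; an owner must enable it in claude.ai."
```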

### connector_unavailable

HTTP status 400

- `error_code: "connector_unavailable"`

  The connector cannot be enabled for the organization, through this API or in claude.ai: for example, the connector directory no longer lists it or does not offer it to the organization. Deny the Connector Request so that the members waiting on it are answered.

  - `details: BetaConnectorUnavailableErrorDetails`

    - `error_code: "connector_unavailable"`

### too_many_connectors

HTTP status 400

- `error_code: "too_many_connectors"`

  The organization has more connectors than this endpoint can list or, with the `enabled` filter, more connector tool restrictions than it can filter by. Retrying the same request will not help. The error message says whether listing without the `enabled` filter will.

  - `details: BetaTooManyConnectorsErrorDetails`

    - `error_code: "too_many_connectors"`
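All four errors in this section share HTTP status 400, so `error_code` is what tells them apart. A minimal sketch that maps each code to a follow-up step, assuming the code has already been read from the response; the helper `next_step` and its output labels are hypothetical.

```bash
# Hypothetical helper: map an error_code to a local follow-up label.
next_step() {
  case $1 in
    # An owner must enable the connector in claude.ai.
    connector_previously_removed|connector_requires_setup) echo 'ask_owner' ;;
    # The connector cannot be enabled, so answer the waiting members.
    connector_unavailable) echo 'deny_request' ;;
    # Retrying will not help; the message says whether dropping "enabled" will.
    too_many_connectors) echo 'read_message' ;;
    *) echo 'unhandled' ;;
  esac
}

next_step connector_unavailable  # prints "deny_request"
```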

## Connectors › RBAC Roles

### List Connector RBAC Roles

**GET** `/v1/organizations/connectors/{connector_id}/rbac_roles`

List what each of the organization's RBAC Roles grants for one Connector.

There is one entry per RBAC Role the organization has, whether or not the role grants
the connector, in the order the List RBAC Roles endpoint returns the roles. RBAC Roles
limit only members whose organization role is `managed`. Such a member may use the
connector when any RBAC Role they hold grants it, and the Connector's `enabled` switch
and `tool_policies` still apply. An organization with no RBAC Roles gets an empty
list. Read a role's `display_name` with the Get RBAC Role endpoint, which needs its
own scopes.

An entry's `permission` is `unknown` when this endpoint could not determine that role's
access, either because the role holds more permissions than this endpoint reads or
because the role was no longer found when its permissions were read. Do not treat
`unknown` as `blocked`. Read the page again, and if the value persists, list that role's
permissions with the List RBAC Role Permissions endpoint, which needs one of its own
scopes, such as `read:org_audit`.
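These rules for a `managed` member can be sketched as a small check over the `permission` values of the roles the member holds. The helper `managed_member_access` and its outputs are hypothetical, and counting `custom` as a grant is an assumption. The sketch does not apply `tool_policies`, which still limit each tool.

```bash
# Hypothetical helper: managed_member_access ENABLED PERMISSION...
# ENABLED is the Connector's "enabled" value; each PERMISSION belongs to a role
# the member holds. Prints yes, no or undetermined.
managed_member_access() {
  enabled=$1
  shift
  if [ "$enabled" != true ]; then
    echo no
    return 0
  fi
  result=no
  for permission in "$@"; do
    case $permission in
      # Any one granting role is enough. Assumption: "custom" counts as a grant.
      allow|ask|custom) echo yes; return 0 ;;
      blocked) ;;
      # "unknown" (or any unrecognized value) is not treated as "blocked".
      *) result=undetermined ;;
    esac
  done
  echo "$result"
}

managed_member_access true blocked ask      # prints "yes"
managed_member_access true blocked unknown  # prints "undetermined"
managed_member_access false allow           # prints "no"
```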

**Accepted credentials:** an Admin API key with the `read:connectors` or `read:org_audit` scope, or a Compliance Access Key with the `read:compliance_org_data` scope. The `read:compliance_org_data` scope is accepted only while the Compliance API is enabled.

Every request must include the beta header `anthropic-beta: ce-connectors-2026-09-16`. A request without it returns `404`, exactly as if the endpoint did not exist. The Connectors API is in beta and is available to Claude Enterprise organizations only. It is not available to Claude Platform (Claude Console) organizations, or to organizations with HIPAA readiness enabled.

#### Path parameters

- `connector_id: string`

  ID of the Connector (prefixed `mcpsrv_`).

#### Query parameters

- `limit: optional number`

  Page size; default 20, max 100.

  default: 20, minimum: 1, maximum: 100

- `organization_id: optional string`

  For a `read:compliance_org_data` or `read:org_audit` key created for all of a parent organization's linked organizations, this is the child organization to read instead of the organization the key was created in. Give it as the organization's UUID or its `org_`-prefixed ID. A value in neither form returns a 400; an organization that is not a child of the key's parent, or where the Connectors API is not available, returns a 404.

  Any other key may pass only its own organization's ID here; another organization returns a 404. A key with no organization of its own must always pass `organization_id`.

- `page: optional string`

  Opaque cursor from a previous response's `next_page`.
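A minimal sketch of reading a child organization with a parent-level key, passing `organization_id` and `limit` as query parameters. The helper `list_roles_for_org` and its loose client-side ID check are assumptions; the URL and headers follow this endpoint's example request.

```bash
# Hypothetical helper: list_roles_for_org CONNECTOR_ID ORGANIZATION_ID
# Assumption: ANTHROPIC_API_KEY holds a key allowed to read that organization.
list_roles_for_org() {
  case $2 in
    # Loose shape check only: an org_ prefix or the 8-4-4-4-12 UUID layout.
    org_?*|????????-????-????-????-????????????) ;;
    *) echo 'organization_id must be a UUID or an org_ ID' >&2; return 1 ;;
  esac
  # -G sends the --data-urlencode values as the query string of a GET request.
  curl -sS -G "https://api.anthropic.com/v1/organizations/connectors/$1/rbac_roles" \
      --data-urlencode "organization_id=$2" \
      --data-urlencode 'limit=100' \
      -H 'anthropic-version: 2026-10-21' \
      -H 'anthropic-beta: ce-connectors-2026-09-16' \
      -H "Authorization: Bearer $ANTHROPIC_API_KEY"
}
```

Call it as `list_roles_for_org "$CONNECTOR_ID" "$CHILD_ORG_ID"`, where `CHILD_ORG_ID` is a placeholder for the child organization's ID.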

#### Headers

- `"anthropic-beta": array of AnthropicBeta`

  This endpoint is in beta: requests must send `ce-connectors-2026-09-16` in this header.

  - `string`

  - `"computer-use-2024-10-22"`

  - `"computer-use-2025-01-24"`

  - `"output-128k-2025-02-19"`

  - `"mcp-client-2025-04-04"`

  - `"mcp-client-2025-11-20"`

  - `"dev-full-thinking-2025-05-14"`

  - `"interleaved-thinking-2025-05-14"`

  - `"code-execution-2025-05-22"`

  - `"context-1m-2025-08-07"`

  - `"context-management-2025-06-27"`

  - `"model-context-window-exceeded-2025-08-26"`

  - `"fast-mode-2026-02-01"`

  - `"output-300k-2026-03-24"`

  - `"user-profiles-2026-03-24"`

  - `"user-profiles-2026-08-18"`

  - `"user-profiles-2026-09-04"`

  - `"advisor-tool-2026-03-01"`

  - `"managed-agents-2026-04-01"`

  - `"dreaming-2026-04-21"`

  - `"thinking-token-count-2026-05-13"`

  - `"server-side-fallback-2026-06-01"`

  - `"server-side-fallback-2026-07-01"`

  - `"fallback-credit-2026-06-01"`

  - `"fallback-credit-2026-07-01"`

  - `"agent-memory-2026-07-22"`

  - `"mid-conversation-tool-changes-2026-07-01"`

  - `"compact-2026-01-12"`

  - `"computer-use-2025-11-24"`

  - `"mcp-tunnels-2026-06-22"`

  - `"structured-outputs-2025-11-13"`

  - `"task-budgets-2026-03-13"`

  - `"thinking-display-updates-2026-08-18"`

  - `"mid-conversation-output-config-2026-07-01"`

  - `"thinking-binding-controls-2026-08-01"`

  - `"mid-conversation-system-clear-at-2026-08-21"`

  - `"compact-2026-09-04"`

  - `"inline-tools-2026-09-15"`

  - `"mcp-client-2026-09-15"`

  - `"ce-plugins-2026-09-01"`

  - `"spend-limit-reads-2026-09-26"`

  - `"telemetry-destinations-2026-08-11"`

  - `"webhooks-2026-10-07"`

  - `"admin-user-sign-out-2026-10-08"`

  - `"message-threads-2026-08-12"`

  - `"analytics-usage-cost-2026-08-24"`

  - `"experimental-claude-tag-2026-10-21"`

  - `"admin-ip-allowlist-2026-10-22"`

  - `"ce-claude-code-managed-settings-2026-10-06"`

  - `"ce-connectors-2026-09-16"`

  - `"ce-project-tags-2026-10-09"`

  - `"efs-2026-10-01"`

  - `"google-managed-data-controls-2026-09-01"`

  - `"mcp-client-2026-11-21"`

  - `"platform-efs-attestation-2026-11-05"`

  - `"resumption-2026-10-08"`

  - `"thinking-display-titles-2026-12-01"`

  - `"user-profiles-billing-2026-10-01"`

#### Returns

- `data: array of BetaConnectorRBACRole`

  - `type: "connector_rbac_role"`

    Object type. Always `connector_rbac_role`.

    default: connector_rbac_role

  - `connector_id: string`

    Tagged ID of the connector (`mcpsrv_` prefix).

  - `granted_via: "all_connectors" or "connector" or null`

    null when `permission` is `blocked` or `unknown`. Otherwise, `connector` when the role has a tool-access grant on this connector or one of its tools, and `all_connectors` when only the role's grant on all connectors covers it. It says where a grant exists, not which grant set the `permission` level.

    - `"all_connectors"`

    - `"connector"`

  - `permission: "allow" or "ask" or "blocked" or 2 more`

    `allow` (members need not approve each tool call), `ask` (members approve tool calls), `blocked` (the role does not grant the connector), `custom` (the role grants some of the connector's tools individually) or `unknown` (this endpoint did not read the role's grants, either because the role holds more permissions than this endpoint reads or because the role was no longer found when its grants were read; list them with the List RBAC Role Permissions endpoint).

    - `"allow"`

    - `"ask"`

    - `"blocked"`

    - `"custom"`

    - `"unknown"`

  - `rbac_role_id: string`

    Tagged ID of the RBAC Role (`rbac_role_` prefix), as the RBAC Roles endpoints list it.

- `next_page: string or null`

  Token to provide as `page` in the subsequent request to retrieve the next page of data.
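The rule relating `granted_via` to `permission` can be restated as a short sketch. It mirrors the field description rather than the service's implementation; the helper `expected_granted_via` and its yes/no argument are hypothetical.

```bash
# Hypothetical helper: expected_granted_via PERMISSION HAS_CONNECTOR_GRANT
# HAS_CONNECTOR_GRANT is "yes" when the role has a tool-access grant on this
# connector or one of its tools.
expected_granted_via() {
  case $1 in
    blocked|unknown) echo null ;;
    *) if [ "$2" = yes ]; then echo connector; else echo all_connectors; fi ;;
  esac
}

expected_granted_via allow yes  # prints "connector"
expected_granted_via ask no     # prints "all_connectors"
expected_granted_via unknown no # prints "null"
```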

#### Example

```bash
curl "https://api.anthropic.com/v1/organizations/connectors/$CONNECTOR_ID/rbac_roles" \
    -H 'anthropic-version: 2026-10-21' \
    -H 'anthropic-beta: ce-connectors-2026-09-16' \
    -H "Authorization: Bearer $ANTHROPIC_API_KEY"
```

##### Response (200)

```json
{
  "data": [
    {
      "connector_id": "connector_id",
      "granted_via": "all_connectors",
      "permission": "allow",
      "rbac_role_id": "rbac_role_id",
      "type": "connector_rbac_role"
    }
  ],
  "next_page": "next_page"
}
```
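To read every role, pass each response's `next_page` back as `page`. A minimal sketch, assuming `jq` is installed and that a null `next_page` marks the last page; the helper `list_all_rbac_roles` and its tab-separated output are hypothetical.

```bash
# Hypothetical helper: print rbac_role_id, permission and granted_via for every role.
# Assumptions: jq is installed, ANTHROPIC_API_KEY is set, and a null next_page
# means there are no more pages.
list_all_rbac_roles() {
  connector_id=$1
  page=''
  while :; do
    # Rebuild the query arguments, adding the cursor after the first request.
    set -- --data-urlencode 'limit=100'
    if [ -n "$page" ]; then
      set -- "$@" --data-urlencode "page=$page"
    fi
    body=$(curl -sS --fail -G \
        "https://api.anthropic.com/v1/organizations/connectors/$connector_id/rbac_roles" \
        "$@" \
        -H 'anthropic-version: 2026-10-21' \
        -H 'anthropic-beta: ce-connectors-2026-09-16' \
        -H "Authorization: Bearer $ANTHROPIC_API_KEY") || return 1
    printf '%s\n' "$body" |
      jq -r '.data[] | [.rbac_role_id, .permission, (.granted_via // "null")] | @tsv'
    page=$(printf '%s\n' "$body" | jq -r '.next_page // empty')
    [ -n "$page" ] || break
  done
}
```

Call it as `list_all_rbac_roles "$CONNECTOR_ID"`. The cursor is opaque, so the sketch URL-encodes it and never parses it.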