---
title: Cost
url: https://platform.claude.com/docs/en/api/beta/organization/analytics/cost
---

# Cost

## Get Cost By Dimension

**GET** `/v1/organizations/analytics/cost`

Get cost in USD across a date range, broken out by dimension.

Returns one row per combination of the requested `group_by[]`
dimensions (and per time bucket, when `time_bucket_width` is set) that has
cost in the range, ranked by spend or ordered by time bucket. Every
combination is returned across pages. With neither `group_by[]` nor
`time_bucket_width`, a single row aggregates the whole range. The report
includes all cost, whether or not it is attributable to a seat user.

Requires an API key with the `read:analytics` scope, or an Admin API key.

This endpoint is in beta and is not available to organizations with HIPAA
readiness enabled: their API requests return a 400 error. A parent
organization's report across its child organizations leaves out the child
organizations that have HIPAA readiness enabled. If the parent has child
organizations and all of them have HIPAA readiness enabled, the request
returns a 400 error.
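
As a minimal sketch of how dimensions and time buckets combine into rows, the function here requests one row per model per day. The name `daily_cost_by_model` is hypothetical, and the sketch assumes `ANTHROPIC_API_KEY` holds a key with access to this endpoint.

```bash
# Hypothetical helper: one row per (day, model) pair that has cost.
# Usage: daily_cost_by_model STARTING_AT ENDING_AT
# Assumes ANTHROPIC_API_KEY is set; fetches the first page only.
daily_cost_by_model() {
  curl -sS -G https://api.anthropic.com/v1/organizations/analytics/cost \
    -H 'anthropic-version: 2026-10-21' \
    -H 'anthropic-beta: analytics-usage-cost-2026-08-24' \
    -H "Authorization: Bearer $ANTHROPIC_API_KEY" \
    --data-urlencode "starting_at=$1" \
    --data-urlencode "ending_at=$2" \
    --data-urlencode 'group_by[]=model' \
    --data-urlencode 'time_bucket_width=1d' \
    --data-urlencode 'order_by=time'
}
```

For example, `daily_cost_by_model 2026-09-01T00:00:00Z 2026-09-08T00:00:00Z` covers seven daily buckets. The function takes `ending_at` as a required argument because the endpoint requires it whenever `time_bucket_width` is set.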

### Query parameters

- `starting_at: string`

  Start of the range, inclusive, as an RFC 3339 timestamp with a time zone. Must be no earlier than 2026-01-01T00:00:00Z and, on the first page, must fall on a UTC day no more than 456 days before the current UTC day.

  format: date-time

- `"actor_ids[]": optional array of string`

  Filter to usage attributed to specific identities, by tagged ID: a `user_...`, `svac_...` (service account), or `apikey_...` ID. An `apikey_` entry matches only usage attributed to the key itself, not usage on that key attributed to a user or service account (use `api_key_ids[]` for every request a key authenticated). Federated identities have no tagged ID; select them with `actor_types[]`. Use `group_by[]=actor` to break out per-identity values.

  maxItems: 100

- `"actor_types[]": optional array of BetaAnalyticsActorType`

  Filter to usage attributed to specific kinds of identity. Use `group_by[]=actor_type` to break out per-kind values.

  maxItems: 100

  - `"api_actor"`

  - `"federated_actor"`

  - `"service_account_actor"`

  - `"user_actor"`

- `"agent_ids[]": optional array of string`

  Filter to usage incurred by sessions of specific Claude Managed Agents agents. Use `group_by[]=agent_id` to break out per-agent values.

  maxItems: 100

- `"api_key_ids[]": optional array of string`

  Filter to usage authenticated by specific API keys, by tagged API key ID (`apikey_...`), whichever identity the usage is attributed to. Include an empty entry (`api_key_ids[]=`) to also match usage that no API key authenticated. Use `group_by[]=api_key_id` to break out per-key values; usage without a key has a null `api_key_id`.

  maxItems: 100

- `"claude_project_ids[]": optional array of string`

  Filter to usage in specific claude.ai Projects, by Project ID (for example `claude_proj_...` or `chan_...`), matched exactly. Usage outside a Project never matches. Use `group_by[]=claude_project_id` to break out per-Project values.

  maxItems: 100

- `"claude_tag_categories[]": optional array of BetaAnalyticsClaudeTagCategory`

  Filter to Claude Tag (Claude in Slack) usage in specific spend categories. Usage with no category never matches. Use `group_by[]=claude_tag_category` to break out per-category values.

  maxItems: 100

  - `"dm"`

  - `"engaged"`

  - `"monitoring"`

  - `"proactive"`

  - `"scheduled"`

- `"claude_tag_user_ids[]": optional array of string`

  Filter to Claude Tag (Claude in Slack) usage attributed to specific Slack users, by Slack user ID (for example `U0123ABCDEF`), not claude.ai user ID. Usage that is not Claude Tag, and Claude Tag usage not attributed to a single user, never matches. Use `group_by[]=claude_tag_user_id` to break out per-user values.

  maxItems: 100

- `"context_windows[]": optional array of BetaAnalyticsContextWindow`

  Filter to specific context-window pricing tiers. Use `group_by[]=context_window` to break out per-tier values.

  maxItems: 100

  - `"0-200k"`

  - `"200k-1M"`

- `"deployment_ids[]": optional array of string`

  Filter to usage incurred by Claude Managed Agents sessions that specific deployments started. Use `group_by[]=deployment_id` to break out per-deployment values.

  maxItems: 100

- `ending_at: optional string`

  End of the range, exclusive. Required when `time_bucket_width` is set; otherwise it defaults to the earlier of now and `starting_at` plus 31 days. The range may span at most 31 days. With `claude_project_id` or a tag in `group_by[]`, that maximum can be lower and `ending_at` can be required: see the `claude_project_id` row field and `group_by[]`. A `starting_at` or `ending_at` in the last second of a minute, such as 23:59:59, counts as the start of the next minute.

  format: date-time

- `"environment_ids[]": optional array of string`

  Filter to usage incurred by Claude Managed Agents sessions that ran in specific environments. Use `group_by[]=environment_id` to break out per-environment values.

  maxItems: 100

- `exclude_deleted_users: optional boolean`

  If true, omit rows whose `actor` is a `user_actor` with `deleted: true`. Requires `group_by[]=actor`. Rows for other actor types, and rows whose `actor` is null, are always kept. A page may contain fewer than `limit` rows; use `has_more` and `next_page` to paginate as usual.

  default: false

- `"group_by[]": optional array of BetaAnalyticsCostGroupBy or string`

  Dimensions to break cost out by: at most 5, not counting `cost_type` and `token_type`. The response has one row per combination of their values with cost in the range (and per time bucket, when `time_bucket_width` is set), and every combination is returned across pages rather than a capped top set. When omitted, and `time_bucket_width` is not set, a single row aggregates the whole range.

  Rows split out by `cost_type` and `token_type` do not count toward `limit`. `cost_type` returns one row per cost component: tokens, web search, code execution, and `session_usage` (Claude Managed Agents session time). `token_type` returns one row per token type, each with `cost_type: "tokens"`. Combining both returns the per-token-type rows plus the web-search, code-execution, and session-usage rows.

  Also takes up to 5 claude.ai Project tags, written as `tags.claude_project[<key>]` (for example `tags.claude_project[cost_code]`); these don't count toward the 5 dimensions. `tags.claude_apps[<key>]` tags work the same way, and the two kinds share the limit of 5. With `time_bucket_width` set to `1h` or `1m`, `group_by[]` takes only 1 tag.

  A `tags.claude_apps[<key>]` tag shows the chat or session's value for usage with no `claude_project_id`, and otherwise the Project's value. If the Project has no value for the key, the value is null. A value set on a chat or session while it's in that Project may or may not count.

  Grouping by a tag has the date-range limits given on the `claude_project_id` row field, and cannot be combined with `group_by[]=rbac_group_id` or the `rbac_group_ids[]` filter. For those date-range limits, one `tags.claude_apps[<key>]` key counts as grouping by Project. Combined with `claude_project_id`, it needs daily buckets or none. Combined with a Project tag or another `tags.claude_apps[<key>]` key, it counts as another dimension for those limits, though not toward the 5 dimensions.

  A request that groups by a tag gets a 400 error when it uses a parent organization's API key, or when the organization can't use these tags.

  maxItems: 100

  - `BetaAnalyticsCostGroupBy = "actor" or "actor_type" or "agent_id" or 20 more`

    - `"actor"`

    - `"actor_type"`

    - `"agent_id"`

    - `"api_key_id"`

    - `"claude_project_id"`

    - `"claude_tag_category"`

    - `"claude_tag_user_id"`

    - `"context_window"`

    - `"cost_type"`

    - `"deployment_id"`

    - `"environment_id"`

    - `"inference_geo"`

    - `"model"`

    - `"organization_id"`

    - `"product"`

    - `"rbac_group_id"`

    - `"service_tier"`

    - `"session_id"`

    - `"slack_channel_id"`

    - `"speed"`

    - `"token_type"`

    - `"user_profile_id"`

    - `"workspace_id"`

  - `string`

- `"inference_geos[]": optional array of BetaAnalyticsInferenceGeoFilter`

  Filter to specific inference regions. `not_available` matches rows where the region is unset. Use `group_by[]=inference_geo` to break out per-region values.

  maxItems: 100

  - `"global"`

  - `"not_available"`

  - `"us"`

- `limit: optional number`

  Number of rows per page (1-1000, default 20). Rows split out by `cost_type` or `token_type` (cost endpoint only) do not count toward this limit, so `data` can hold more than `limit` rows.

  default: 20, minimum: 1, maximum: 1000

- `"models[]": optional array of string`

  Models to include. Defaults to all models. Use `group_by[]=model` to break out per-model values.

  maxItems: 100

- `order: optional BetaAnalyticsUsageCostSortOrder`

  Sort direction of the `order_by` metric, or of the time buckets when `order_by` is `time` and `time_bucket_width` is set. Defaults to `desc`.

  - `"asc"`

  - `"desc"`

- `order_by: optional BetaAnalyticsCostOrderBy`

  Row order. A metric ranks rows by that metric in the `order` direction. `time` orders rows by time bucket in the `order` direction (newest first by default) and, within a bucket, by `amount`, highest first. `time` takes effect only with `time_bucket_width`; without it, `time` is the same as `amount`. Defaults to `amount`.

  - `"amount"`

  - `"list_amount"`

  - `"time"`

- `"organization_ids[]": optional array of string`

  Filter a parent organization's report to specific child organizations, by organization UUID or `org_` ID; an ID that is not one of its child organizations matches nothing. The report leaves out child organizations with HIPAA readiness enabled, and naming one returns a 400 error. Requires an API key created at the parent organization level. Use `group_by[]=organization_id` to break out per-organization values.

  maxItems: 100

- `page: optional string`

  Opaque cursor from a previous response's `next_page` field.

- `"products[]": optional array of BetaAnalyticsUsageCostProductFilter`

  Product surfaces to include. Defaults to all products. Use `group_by[]=product` to break out per-product values.

  maxItems: 100

  - `"chat"`

  - `"chat_cowork_unified"`

  - `"claude_code"`

  - `"claude_console"`

  - `"claude_design"`

  - `"claude_in_chrome"`

  - `"claude_meetings"`

  - `"claude_tag"`

  - `"cowork"`

  - `"managed_agents_api"`

  - `"message_batches_api"`

  - `"messages_api"`

  - `"office_agent"`

  - `"science"`

- `"rbac_group_ids[]": optional array of string`

  Filter to usage attributed to specific RBAC groups. Accepts tagged RBAC group IDs (`rbac_group_...`) or bare group UUIDs. A row matches when the user belonged to any of the listed groups on the (UTC) day the usage occurred; usage with no group attribution never matches.

  maxItems: 100

- `"service_tiers[]": optional array of BetaAnalyticsServiceTier`

  Filter to specific service tiers. Use `group_by[]=service_tier` to break out per-tier values.

  maxItems: 100

  - `"batch"`

  - `"flex"`

  - `"flex_discount"`

  - `"priority"`

  - `"priority_on_demand"`

  - `"standard"`

- `"session_ids[]": optional array of string`

  Filter to usage incurred by specific Claude Managed Agents sessions, by tagged session ID (`sesn_...`). Use `group_by[]=session_id` to break out per-session values.

  maxItems: 100

- `"slack_channel_ids[]": optional array of string`

  Filter to usage originating from specific Slack channels. Use `group_by[]=slack_channel_id` to break out per-channel values.

  maxItems: 100

- `"speeds[]": optional array of BetaAnalyticsSpeed`

  Filter to `fast` or `standard` inference mode. Use `group_by[]=speed` to break out per-mode values.

  maxItems: 100

  - `"fast"`

  - `"standard"`

- `tags: optional object`

  Filter by tag value. `tags[claude_project][cost_code][]=CC4410` matches the tags of the claude.ai Project the usage ran in. `tags[claude_apps][cost_code][]=CC4410` matches the value that `tags.claude_apps[cost_code]` shows in `group_by[]`.

  Values for one key combine with OR, and different keys combine with AND. An empty value matches usage with no value for that key. A request may hold at most 20 values across all keys.

  A filter's keys and values are part of the URL, so they can appear in request logs. A request with this filter gets a 400 error when it uses a parent organization's API key, or when the organization can't use these tags.

  - `claude_apps: optional map[array of string]`

  - `claude_project: optional map[array of string]`

- `time_bucket_width: optional BetaAnalyticsTimeBucketWidth`

  Time-bucket granularity. When set, rows are returned per time bucket (one per bucket and dimension combination with usage), each row's `starting_at` and `ending_at` are that bucket's bounds, and each bucket's rows count toward `limit`. `ending_at` is required when `time_bucket_width` is set. With `time_bucket_width=1m`, the range may span at most 24 hours, or 6 hours when `group_by[]` has `claude_project_id` or a tag. When omitted, each row aggregates the requested range, with `starting_at` and `ending_at` each rounded down to the hour.

  - `"1d"`

  - `"1h"`

  - `"1m"`

- `"user_profile_ids[]": optional array of string`

  Filter to usage attributed to specific user profiles, by tagged user profile ID (`uprof_...`). Use `group_by[]=user_profile_id` to break out per-profile values.

  maxItems: 100

- `"workspace_ids[]": optional array of string`

  Filter to usage in specific workspaces, by tagged workspace ID (`wrkspc_...`). Use `group_by[]=workspace_id` to break out per-workspace values.

  maxItems: 100
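
The maximum date range depends on both the bucket width and the grouping. A minimal sketch of a client-side lookup follows. The function `max_range_hours` and the labels `plain`, `project`, and `mixed` are hypothetical. It assumes that Project-only grouping with daily buckets or none keeps the general 31-day limit, and it does not model parent-organization keys, the tag-count limits, or the `tags.claude_apps[<key>]` special cases.

```bash
# Hypothetical helper: print the widest allowed range, in hours.
# Usage: max_range_hours WIDTH GROUPING
#   WIDTH:    none | 1d | 1h | 1m
#   GROUPING: plain   (no claude_project_id and no tag)
#             project (only claude_project_id and/or Project tags)
#             mixed   (claude_project_id or a Project tag plus another dimension)
max_range_hours() {
  case "$2:$1" in
    plain:1m)                     echo 24 ;;
    plain:none|plain:1d|plain:1h) echo 744 ;;  # 31 days
    project:1m)                   echo 6 ;;
    project:1h)                   echo 72 ;;   # 3 days
    project:none|project:1d)      echo 744 ;;  # assumed: general 31-day limit
    mixed:none|mixed:1d)          echo 72 ;;   # 3 days; ending_at is required
    *)
      # Covers mixed grouping with 1h or 1m buckets, and unknown inputs.
      echo "unsupported combination: $1 with $2" >&2
      return 1
      ;;
  esac
}
```

A client could use the result to split a longer reporting period into several requests; the server remains the authority on which ranges it accepts.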

### Headers

- `"anthropic-version": optional string`

  The version of the Claude API you want to use.

  Read more about [versioning and the version history](https://platform.claude.com/docs/en/api/versioning?sdk=http).

- `"anthropic-beta": array of AnthropicBeta`

  This endpoint is in beta: requests must send `analytics-usage-cost-2026-08-24` in this header.

  - `string`

  - `"computer-use-2024-10-22"`

  - `"computer-use-2025-01-24"`

  - `"output-128k-2025-02-19"`

  - `"mcp-client-2025-04-04"`

  - `"mcp-client-2025-11-20"`

  - `"dev-full-thinking-2025-05-14"`

  - `"interleaved-thinking-2025-05-14"`

  - `"code-execution-2025-05-22"`

  - `"context-1m-2025-08-07"`

  - `"context-management-2025-06-27"`

  - `"model-context-window-exceeded-2025-08-26"`

  - `"fast-mode-2026-02-01"`

  - `"output-300k-2026-03-24"`

  - `"user-profiles-2026-03-24"`

  - `"user-profiles-2026-08-18"`

  - `"user-profiles-2026-09-04"`

  - `"advisor-tool-2026-03-01"`

  - `"managed-agents-2026-04-01"`

  - `"dreaming-2026-04-21"`

  - `"thinking-token-count-2026-05-13"`

  - `"server-side-fallback-2026-06-01"`

  - `"server-side-fallback-2026-07-01"`

  - `"fallback-credit-2026-06-01"`

  - `"fallback-credit-2026-07-01"`

  - `"agent-memory-2026-07-22"`

  - `"mid-conversation-tool-changes-2026-07-01"`

  - `"compact-2026-01-12"`

  - `"computer-use-2025-11-24"`

  - `"mcp-tunnels-2026-06-22"`

  - `"structured-outputs-2025-11-13"`

  - `"task-budgets-2026-03-13"`

  - `"thinking-display-updates-2026-08-18"`

  - `"mid-conversation-output-config-2026-07-01"`

  - `"thinking-binding-controls-2026-08-01"`

  - `"mid-conversation-system-clear-at-2026-08-21"`

  - `"compact-2026-09-04"`

  - `"inline-tools-2026-09-15"`

  - `"mcp-client-2026-09-15"`

  - `"ce-plugins-2026-09-01"`

  - `"spend-limit-reads-2026-09-26"`

  - `"telemetry-destinations-2026-08-11"`

  - `"webhooks-2026-10-07"`

  - `"admin-user-sign-out-2026-10-08"`

  - `"message-threads-2026-08-12"`

  - `"analytics-usage-cost-2026-08-24"`

  - `"experimental-claude-tag-2026-10-21"`

  - `"admin-ip-allowlist-2026-10-22"`

  - `"ce-claude-code-managed-settings-2026-10-06"`

  - `"ce-connectors-2026-09-16"`

  - `"ce-project-tags-2026-10-09"`

  - `"efs-2026-10-01"`

  - `"google-managed-data-controls-2026-09-01"`

  - `"mcp-client-2026-11-21"`

  - `"platform-efs-attestation-2026-11-05"`

  - `"resumption-2026-10-08"`

  - `"thinking-display-titles-2026-12-01"`

  - `"user-profiles-billing-2026-10-01"`
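
Because every request must carry the beta value, it can help to set the headers in one place. This minimal sketch wraps curl in a hypothetical `cost_report` function that sends the headers and URL-encodes the value of each `key=value` argument. It assumes `ANTHROPIC_API_KEY` is set.

```bash
# Hypothetical helper: call the cost endpoint with the required headers.
# Usage: cost_report key=value [key=value ...]
# Assumes ANTHROPIC_API_KEY is set.
cost_report() {
  # Replace each argument with a "--data-urlencode key=value" pair:
  # append the pair, then drop the original from the front of the list.
  for param in "$@"; do
    set -- "$@" --data-urlencode "$param"
    shift
  done
  curl -sS -G https://api.anthropic.com/v1/organizations/analytics/cost \
    -H 'anthropic-version: 2026-10-21' \
    -H 'anthropic-beta: analytics-usage-cost-2026-08-24' \
    -H "Authorization: Bearer $ANTHROPIC_API_KEY" \
    "$@"
}
```

Quote arguments that contain brackets so the shell does not treat them as glob patterns, for example `cost_report starting_at=2026-09-01T00:00:00Z 'tags[claude_project][cost_code][]=CC4410'`.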

### Returns

- `data: array of BetaAnalyticsCostItem`

  Rows for this page, in the order set by `order_by` and `order`: one per combination of the `group_by[]` dimensions (and per time bucket, when `time_bucket_width` is set) with usage or cost in the range, or a single row when neither is set. Rows split out by `cost_type` or `token_type` (cost endpoint only) stay adjacent and are ranked as one unit.

  - `cost: BetaAnalyticsCostMetrics`

    Cost for this row.

    - `amount: string`

      Amount (post-discount, pre-credit) in fractional cents (minor units), as a decimal string. For example, `"41280.000000"` is $412.80.

    - `currency: string`

      Currency code for the cost amount. Currently always `"USD"`.

      default: USD

    - `list_amount: string`

      List-price amount (pre-discount) in fractional cents.

    - `requests: number or null`

      Number of API requests in this row's scope. Null when `group_by[]` includes `cost_type` or `token_type`, because the count has no per-component attribution; read it from the ungrouped response instead. For sandbox and code-execution events, this counts execution spans rather than HTTP requests (these rows surface with `product: null`).

  - `ending_at: string`

    End of the period this row covers (exclusive), as an RFC 3339 UTC timestamp: the end of the row's time bucket when a time-bucket width is set; otherwise the requested `ending_at` (or, when omitted, the earlier of now and `starting_at` plus 31 days) rounded down to the hour, because without a time bucket the report covers whole hours.

    format: date-time

  - `group: BetaAnalyticsCostGroup`

    The dimension values this row's cost is broken out by.

    - `actor: BetaAnalyticsActor or null`

      The identity the usage is attributed to: the user if one is attributed, else the service account, else the federated (cloud-platform) identity, else the API key. Populated only when `actor` is in `group_by[]`. Null for usage with no attributable identity, and for users' and federated identities' usage when the reader is a member who can see only some workspaces. Distinct identities the server cannot render are also null, each in its own row.

      - `BetaAnalyticsReportUserActor object`

        - `type: "user_actor"`

          Actor type. Always `"user_actor"`.

        - `deleted: boolean`

          True when the account has been deleted, or when the user is no longer a member of the organization or its associated organizations (for example, their membership was removed or they were deprovisioned via your identity provider). `email_address` and `name` follow the rules described on those fields. The `user_id` is still populated for reconciliation.

        - `email_address: string or null`

          The user's current email address, including for most users who are no longer members of the organization. Null when the account has been deleted and for system-minted service accounts. Can also be withheld (null) for a user who is no longer a member.

        - `name: string or null`

          The user's current full name. `"Deleted User"` when the account has been deleted, or when the user is no longer a member and the organization hides removed users' names. Otherwise null when the user has not set one, or when `email_address` is withheld.

        - `user_id: string`

          Tagged user ID.

      - `BetaAnalyticsServiceAccountActor object`

        - `type: "service_account_actor"`

        - `service_account_id: string`

          Tagged service account ID.

      - `BetaAnalyticsFederatedActor object`

        - `type: "federated_actor"`

        - `provider: BetaAnalyticsFederatedActorProvider`

          The trusted provider that asserted the caller's identity.

          - `BetaAnalyticsFederatedActorAWSProvider object`

            - `type: "aws"`

            - `account_id: string`

              The AWS account the organization is bound to.

            - `signed_principal: string`

              The AWS-signed ARN of the IAM principal that made the requests.

          - `BetaAnalyticsFederatedActorAzureProvider object`

            - `type: "azure"`

            - `subscription_id: string`

              The Azure subscription the organization is bound to.

          - `BetaAnalyticsFederatedActorGCPProvider object`

            - `type: "gcp"`

            - `project_number: string`

              The Google Cloud project the organization is bound to.

          - `BetaAnalyticsFederatedActorOIDCProvider object`

            - `type: "oidc"`

            - `issuer: string or null`

              The federation issuer's URL.

        - `subject: string or null`

          The provider's identifier for the caller: on `aws`, the IAM principal ARN (one role is one actor across its sessions); on `gcp`, the caller's IAM principal identifier as Google Cloud reports it, such as `serviceAccount:<email>`, `user:<email>`, or a `principal://...` URI.

      - `BetaAnalyticsAPIActor object`

        - `type: "api_actor"`

        - `api_key_id: string`

          Tagged API key ID.

    - `actor_type: BetaAnalyticsActorType or null`

      Kind of identity the usage is attributed to; matches `actor.type` when `actor` is set. Populated only when `actor_type` is in `group_by[]`.

      - `"api_actor"`

      - `"federated_actor"`

      - `"service_account_actor"`

      - `"user_actor"`

    - `agent_id: string or null`

      Claude Managed Agents agent whose session incurred the usage. Populated only when `agent_id` is in `group_by[]`; null for usage outside a managed session.

    - `api_key_id: string or null`

      API key that authenticated the requests, as a tagged API key ID, whichever identity `actor` resolves to. Populated only when `api_key_id` is in `group_by[]`; null for usage not authenticated by an API key.

    - `claude_project_id: string or null`

      claude.ai Project the usage ran in, as its Project ID (for example `claude_proj_...` or `chan_...`), never the Project name. Claude Enterprise organizations only: where the organization can't use this dimension, a request that groups or filters by it gets a 400 error.

      Null unless `claude_project_id` is in `group_by[]`; also null for usage outside a Project, for products that do not record a Project, for most usage from before Project IDs were captured, and for some usage that had no Project assigned when it ran. Grouping by it cannot be combined with `group_by[]=rbac_group_id` or the `rbac_group_ids[]` filter.

      When grouping only by `claude_project_id`, by Project tags, or by both (on `/cost`, `cost_type` and `token_type` don't count as other dimensions), the date range may span at most 3 days with `time_bucket_width` set to `1h` and at most 6 hours with `1m`. A parent organization's API key can group by `claude_project_id` only with daily buckets or none, and can't group by a Project tag.

      Grouping by `claude_project_id` or a Project tag together with any other dimension needs daily buckets or none, an `ending_at`, and a date range of at most 3 days. A parent organization's API key can't group that way.

    - `claude_tag_category: BetaAnalyticsClaudeTagCategory or null`

      Claude Tag (Claude in Slack) spend category: `engaged` (a person addressed Claude in a channel or thread), `proactive` (Claude responded without being addressed), `scheduled` (a scheduled routine ran), `monitoring` (Claude watching a channel it was asked to monitor), or `dm` (direct messages with Claude). Populated only when `claude_tag_category` is in `group_by[]`; null for usage that is not Claude Tag. New categories may be added over time.

      - `"dm"`

      - `"engaged"`

      - `"monitoring"`

      - `"proactive"`

      - `"scheduled"`

    - `claude_tag_user_id: string or null`

      Slack user ID (for example `U0123ABCDEF`) of the member the Claude Tag (Claude in Slack) usage is attributed to, not a claude.ai user ID. Populated only when `claude_tag_user_id` is in `group_by[]`; null for usage that is not Claude Tag and for Claude Tag usage that is not attributed to a single user (for example `monitoring`, and `proactive` usage Claude initiated), so per-user rows can sum to less than the Claude Tag total. Cannot be combined with `group_by[]=rbac_group_id` or the `rbac_group_ids[]` filter.

    - `context_window: BetaAnalyticsContextWindow or null`

      Context-window pricing tier of the usage or cost. Null unless `context_window` is in `group_by[]`; it can also be null on grouped rows with no context-window tier, such as code execution.

      - `"0-200k"`

      - `"200k-1M"`

    - `cost_type: BetaAnalyticsGroupedCostType or null`

      Cost component this row covers; null when the row carries the combined total.

      - `"code_execution"`

      - `"session_usage"`

      - `"tokens"`

      - `"web_search"`

    - `deployment_id: string or null`

      Deployment that started the Claude Managed Agents session. Populated only when `deployment_id` is in `group_by[]`; null for usage outside a managed session and for sessions no deployment started.

    - `environment_id: string or null`

      Claude Managed Agents environment the session ran in. Populated only when `environment_id` is in `group_by[]`; null for usage outside a managed session.

    - `inference_geo: BetaAnalyticsUsageCostInferenceGeo or null`

      Inference region of the usage or cost. Null unless `inference_geo` is in `group_by[]`; it can also be null on grouped rows where the region is not set (the rows that `inference_geos[]=not_available` matches).

      - `"global"`

      - `"us"`

    - `model: string or null`

      Model that produced the usage or cost, as a model name in the form the `models[]` filter accepts (for example, `claude-opus-5-5`). Null unless `model` is in `group_by[]`; it can also be null on grouped rows whose usage or cost is not attributed to a specific model, such as code execution or some flat fees.

    - `organization_id: string or null`

      UUID of the child organization the usage belongs to, on a parent organization's report across its children. Null unless `organization_id` is in `group_by[]`.

    - `product: string or null`

      Product surface that produced the usage or cost. Null unless `product` is in `group_by[]`; it can also be null on grouped rows whose usage cannot be attributed to a known surface. Values include `chat`, `claude_code`, `cowork`, `office_agent`, `claude_in_chrome`, `claude_design`, `claude_tag`, `chat_cowork_unified`, `claude_meetings`, and `science`.

      `claude_tag` is Claude Tag, the Claude product in Slack.

      `chat_cowork_unified` is Chat and Cowork unified, Cowork's features inside claude.ai chat: chat and Cowork usage by a member who has it turned on is reported under this value instead of `chat` or `cowork`. It is accepted as a filter only where Chat and Cowork unified is available.

      `claude_meetings` is work that Claude Meetings runs for the organization rather than for a user account. Some of that work is reported under `claude_code` instead, including work from before the organization's reports began to show `claude_meetings`. Other Claude Meetings usage, such as Claude using a member's connectors in a meeting, is reported as the member's own usage and not under `claude_meetings`.

      `science` is Claude Science. Use of the Claude Science plugin in chat and Cowork can be reported under `chat`, `cowork`, or `chat_cowork_unified` instead.

      `cc_security_autopatch` is work that Claude Security runs for the organization. Some unattributed usage is reported as `other`.

    - `rbac_group_id: string or null`

      RBAC group (team) the usage is attributed to, as a public tagged `rbac_group_...` ID. The activity resources use the same form for this key, so a team has one ID across resources, and the value can be passed back in the `rbac_group_ids[]` filter. Populated only when `rbac_group_id` is in `group_by[]`.

      A user in several groups contributes their full usage to each of those groups' rows, so the named-group rows overlap and their sum can exceed the organization total. A null value marks the single unassigned row: users in no group on that (UTC) day. For the true organization total, run the same query without `group_by[]`.

    - `service_tier: BetaAnalyticsServiceTier or null`

      Service tier the usage was served at. Populated only when `service_tier` is in `group_by[]`; null for usage with no service tier (for example, code execution).

      - `"batch"`

      - `"flex"`

      - `"flex_discount"`

      - `"priority"`

      - `"priority_on_demand"`

      - `"standard"`

    - `session_id: string or null`

      Claude Managed Agents session that incurred the usage. Populated only when `session_id` is in `group_by[]`; null for usage outside a managed session.

    - `slack_channel_id: string or null`

      Slack channel the usage originated from. Populated only when `slack_channel_id` is in `group_by[]`; null for usage outside Slack, for some Claude Tag usage that has no channel recorded, and for usage recorded before channel attribution was enabled.

    - `speed: BetaAnalyticsSpeed or null`

      Inference speed mode of the usage or cost: `fast` or `standard`. Null unless `speed` is in `group_by[]`.

      - `"fast"`

      - `"standard"`

    - `tags: map[map[string]] or null`

      The row's value for each tag in `group_by[]`, under its namespace, as in `{"claude_project": {"cost_code": "CC4410"}}`. A value is null for usage with no value for that key. Keys match ignoring case, so a row's key can differ in case from the key you sent. Under `claude_apps`, a value that isn't one of the key's values shows as `anthropic:unknown:<id>`, where `<id>` is the value's ID, or as `anthropic:unknown` if it has no ID. You can filter on these labels. Null unless a tag is in `group_by[]`.

    - `token_type: BetaAnalyticsTokenType or null`

      Token type when `cost_type` is `tokens`; null otherwise.

      - `"cache_creation.ephemeral_1h_input_tokens"`

      - `"cache_creation.ephemeral_5m_input_tokens"`

      - `"cache_read_input_tokens"`

      - `"output_tokens"`

      - `"uncached_input_tokens"`

    - `user_profile_id: string or null`

      User profile the usage was attributed to, as a tagged `uprof_` ID. Populated only when `user_profile_id` is in `group_by[]`; null for usage that named no profile.

    - `workspace_id: string or null`

      Workspace the usage occurred in, as a tagged workspace ID, including a Claude Platform organization's default workspace. Populated only when `workspace_id` is in `group_by[]`; null for usage in a Claude Enterprise organization's default workspace, which is its only workspace.

  - `starting_at: string`

    Start of the period this row covers (inclusive), as an RFC 3339 UTC timestamp: the start of the row's time bucket when a time-bucket width is set, otherwise the requested `starting_at` rounded down to the hour.

    format: date-time

- `data_refreshed_at: string or null`

  RFC 3339 timestamp of the export this response was served from. Null when no export yet covers any part of the requested range, in which case `data` is empty. Data beyond this watermark is incomplete; for stable results, set `ending_at` to this value or earlier.

  Data is typically refreshed every 4 hours. Values can be revised as late events arrive and reconciliation runs, until about 7 days after the end of the calendar month the usage falls in; for example, values for October 1 can change until about November 7.

  format: date-time

- `has_more: boolean`

  Whether another page is available. When true, pass `next_page` as the `page` parameter to fetch it.

- `next_page: string or null`

  Opaque cursor for the next page, or null when `has_more` is false. Pass it as the `page` parameter, keeping the other parameters unchanged. A cursor can expire after the underlying data refreshes; the request then returns HTTP 410 and pagination must restart from the first page.
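
The pagination rules (`has_more`, `next_page`, and the restart on HTTP 410) can be sketched as a loop. The name `fetch_all_costs`, the grouping by model, and the cap of three restarts are assumptions for illustration; the sketch also assumes `jq` is installed and `ANTHROPIC_API_KEY` is set.

```bash
# Hypothetical helper: print every row, one JSON object per line.
# Usage: fetch_all_costs STARTING_AT ENDING_AT
# Assumes jq is installed and ANTHROPIC_API_KEY is set.
fetch_all_costs() {
  cursor=''
  restarts=0
  rows=$(mktemp)
  body=$(mktemp)
  while :; do
    # Only the page parameter changes between requests.
    code=$(curl -sS -G -o "$body" -w '%{http_code}' \
      https://api.anthropic.com/v1/organizations/analytics/cost \
      -H 'anthropic-version: 2026-10-21' \
      -H 'anthropic-beta: analytics-usage-cost-2026-08-24' \
      -H "Authorization: Bearer $ANTHROPIC_API_KEY" \
      --data-urlencode "starting_at=$1" \
      --data-urlencode "ending_at=$2" \
      --data-urlencode 'group_by[]=model' \
      ${cursor:+--data-urlencode "page=$cursor"})

    # Expired cursor: discard collected rows and restart from the first page.
    # The cap of 3 restarts is an arbitrary choice.
    if [ "$code" = 410 ] && [ "$restarts" -lt 3 ]; then
      cursor=''
      : > "$rows"
      restarts=$((restarts + 1))
      continue
    fi

    # Any other non-200 status: report the response body and give up.
    if [ "$code" != 200 ]; then
      cat "$body" >&2
      rm -f "$rows" "$body"
      return 1
    fi

    jq -c '.data[]' "$body" >> "$rows"
    [ "$(jq -r '.has_more' "$body")" = true ] || break
    cursor=$(jq -r '.next_page' "$body")
  done
  cat "$rows"
  rm -f "$rows" "$body"
}
```

Rows are buffered rather than streamed so that a restart never mixes pages served before and after a data refresh. Since `amount` is in cents, piping the output through `jq -s 'map(.cost.amount | tonumber) | add / 100'` gives an approximate total in dollars for a non-empty result.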

### Errors

Any method can also return the general [HTTP errors](https://platform.claude.com/docs/en/api/errors?sdk=http).

Each code below is the value of `error.details.error_code` in the response body.

- `cmek_key_disabled` (HTTP status 400)

  The workspace's customer-managed encryption key is disabled or revoked. Re-enable the key, then retry.
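
A client can branch on `error.details.error_code` rather than on the status code alone. This is a small sketch, assuming `jq` is installed; `explain_cost_error` and its messages are hypothetical.

```bash
# Hypothetical helper: reads an error response body on stdin (assumes jq)
# and prints a suggested action for its error code.
explain_cost_error() {
  local error_code
  # Fall back to "none" when the body carries no error_code.
  error_code=$(jq -r '.error.details.error_code // "none"')
  case "$error_code" in
    cmek_key_disabled) echo "Re-enable the customer-managed encryption key, then retry." ;;
    *) echo "Unhandled error code: $error_code" ;;
  esac
}
```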

### Example

```bash
curl -G https://api.anthropic.com/v1/organizations/analytics/cost \
    -H 'anthropic-version: 2026-10-21' \
    -H 'anthropic-beta: analytics-usage-cost-2026-08-24' \
    -H "Authorization: Bearer $ANTHROPIC_API_KEY" \
    -d 'starting_at=2026-09-01T00:00:00Z'
```

#### Response (200)

```json
{
  "data": [
    {
      "cost": {
        "amount": "41280.000000",
        "currency": "USD",
        "list_amount": "51600.000000",
        "requests": 128
      },
      "ending_at": "2026-10-01T00:00:00Z",
      "group": {
        "actor": {
          "deleted": false,
          "email_address": "user@example.com",
          "name": "Jane Doe",
          "type": "user_actor",
          "user_id": "user_01WxYzAbCdEfGhJkMnPqRsTu"
        },
        "actor_type": "user_actor",
        "agent_id": "agent_01VHd3EAGJ6PLkP9LM7DDu3f",
        "api_key_id": "apikey_01BcDeFgHjKmNpQrStUvWxYz",
        "claude_project_id": "claude_proj_01Nm7PqRsTuVwXyZaBcDeFgH",
        "claude_tag_category": "dm",
        "claude_tag_user_id": "U0123ABCDEF",
        "context_window": "0-200k",
        "cost_type": "tokens",
        "deployment_id": "depl_01JFC6ihzZHtAuyHsaENdJhY",
        "environment_id": "env_017oTjuGedHtjhJauVC5xGJD",
        "inference_geo": "global",
        "model": "claude-opus-5-5",
        "organization_id": "12345678-1234-5678-1234-567812345678",
        "product": "chat",
        "rbac_group_id": "rbac_group_012rppKaSVsmTo6NqRDXQXNF",
        "service_tier": "standard",
        "session_id": "sesn_0187kPDyNCwibNNvfaPEApCJ",
        "slack_channel_id": "C0123ABCDEF",
        "speed": "fast",
        "tags": {
          "foo": {
            "foo": "string"
          }
        },
        "token_type": "cache_creation.ephemeral_1h_input_tokens",
        "user_profile_id": "uprof_01M33NeYUQK2WV9PpYcsPHLi",
        "workspace_id": "wrkspc_01AbCdEfGhJkLmNpQrStUvWx"
      },
      "starting_at": "2026-09-01T00:00:00Z"
    }
  ],
  "data_refreshed_at": "2026-10-01T04:02:11Z",
  "has_more": true,
  "next_page": "next_page"
}
```
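
The `data_refreshed_at` value in the response can be sent back as `ending_at` to exclude incomplete data. The sketch below assumes `jq` is installed and that the resulting date range is one the endpoint accepts; `cost_request` and `cost_up_to_watermark` are hypothetical names.

```bash
# Hypothetical wrapper: -f makes curl exit non-zero on HTTP errors.
cost_request() {
  curl -fsS -G https://api.anthropic.com/v1/organizations/analytics/cost \
      -H 'anthropic-version: 2026-10-21' \
      -H 'anthropic-beta: analytics-usage-cost-2026-08-24' \
      -H "Authorization: Bearer $ANTHROPIC_API_KEY" \
      "$@"
}

# Hypothetical helper: reads the watermark, then repeats the query up to it.
# Assumes the range from the start to the watermark is accepted by the API.
cost_up_to_watermark() {
  local start="$1" resp watermark
  resp=$(cost_request -d "starting_at=$start") || return 1
  watermark=$(printf '%s\n' "$resp" | jq -r '.data_refreshed_at // empty')
  if [ -z "$watermark" ]; then
    echo "No export covers the requested range yet." >&2
    return 1
  fi
  cost_request -d "starting_at=$start" --data-urlencode "ending_at=$watermark"
}
```

Capping the range at the watermark removes the incomplete tail, but the values inside it can still be revised until about 7 days after the end of the month.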

### Example (Claude Platform on AWS)

```bash
curl -G "https://aws-external-anthropic.$AWS_REGION.api.aws/v1/organizations/analytics/cost" \
    -H 'anthropic-version: 2026-10-21' \
    -H 'anthropic-beta: analytics-usage-cost-2026-08-24' \
    --aws-sigv4 "aws:amz:$AWS_REGION:aws-external-anthropic" \
    --user "$AWS_ACCESS_KEY_ID:$AWS_SECRET_ACCESS_KEY" \
    -H "x-amz-security-token: $AWS_SESSION_TOKEN" \
    -H "anthropic-workspace-id: $ANTHROPIC_AWS_WORKSPACE_ID" \
    -d 'starting_at=2026-09-01T00:00:00Z'
```

### Example (Google Cloud, Anthropic managed)

```bash
curl -G "https://claude.googleapis.com/v1/projects/$ANTHROPIC_GOOGLE_CLOUD_PROJECT/locations/global/claudeOrganization/invoke/v1/organizations/analytics/cost" \
    -H 'anthropic-version: 2026-10-21' \
    -H 'anthropic-beta: analytics-usage-cost-2026-08-24' \
    -H "Authorization: Bearer $(gcloud auth application-default print-access-token)" \
    -d 'starting_at=2026-09-01T00:00:00Z'
```

## Domain types

### Beta Analytics Cost Group

- `BetaAnalyticsCostGroup object`

  The dimension values one cost row is broken out by, including
  `cost_type` and `token_type`.

  - `actor: BetaAnalyticsActor or null`

    The identity the usage is attributed to: the user if one is attributed, else the service account, else the federated (cloud-platform) identity, else the API key. Populated only when `actor` is in `group_by[]`; null for usage with no attributable identity, and for users' and federated identities' usage when the reader is a member who can see only some workspaces. Distinct identities that the server cannot render are also null, each in its own row.

    - `BetaAnalyticsReportUserActor object`

      - `type: "user_actor"`

        Actor type. Always `"user_actor"`.

      - `deleted: boolean`

        True when the account has been deleted, or when the user is no longer a member of the organization or its associated organizations (for example, their membership was removed or they were deprovisioned via your identity provider). `email_address` and `name` follow the rules described on those fields. The `user_id` is still populated for reconciliation.

      - `email_address: string or null`

        The user's current email address, including for most users who are no longer members of the organization. Null when the account has been deleted and for system-minted service accounts. Can also be withheld (null) for a user who is no longer a member.

      - `name: string or null`

        The user's current full name. `"Deleted User"` when the account has been deleted, or when the user is no longer a member and the organization hides removed users' names. Otherwise null when the user has not set one, or when `email_address` is withheld.

      - `user_id: string`

        Tagged user ID.

    - `BetaAnalyticsServiceAccountActor object`

      - `type: "service_account_actor"`

      - `service_account_id: string`

        Tagged service account ID.

    - `BetaAnalyticsFederatedActor object`

      - `type: "federated_actor"`

      - `provider: BetaAnalyticsFederatedActorProvider`

        The trusted provider that asserted the caller's identity.

        - `BetaAnalyticsFederatedActorAWSProvider object`

          - `type: "aws"`

          - `account_id: string`

            The AWS account the organization is bound to.

          - `signed_principal: string`

            The AWS-signed ARN of the IAM principal that made the requests.

        - `BetaAnalyticsFederatedActorAzureProvider object`

          - `type: "azure"`

          - `subscription_id: string`

            The Azure subscription the organization is bound to.

        - `BetaAnalyticsFederatedActorGCPProvider object`

          - `type: "gcp"`

          - `project_number: string`

            The Google Cloud project the organization is bound to.

        - `BetaAnalyticsFederatedActorOIDCProvider object`

          - `type: "oidc"`

          - `issuer: string or null`

            The federation issuer's URL.

      - `subject: string or null`

        The provider's identifier for the caller: on `aws`, the IAM principal ARN (one role is one actor across its sessions); on `gcp`, the caller's IAM principal identifier as Google Cloud reports it, such as `serviceAccount:<email>`, `user:<email>`, or a `principal://...` URI.

    - `BetaAnalyticsAPIActor object`

      - `type: "api_actor"`

      - `api_key_id: string`

        Tagged API key ID.

  - `actor_type: BetaAnalyticsActorType or null`

    Kind of identity the usage is attributed to; matches `actor.type` when `actor` is set. Populated only when `actor_type` is in `group_by[]`.

    - `"api_actor"`

    - `"federated_actor"`

    - `"service_account_actor"`

    - `"user_actor"`

  - `agent_id: string or null`

    Claude Managed Agents agent whose session incurred the usage. Populated only when `agent_id` is in `group_by[]`; null for usage outside a managed session.

  - `api_key_id: string or null`

    API key that authenticated the requests, as a tagged API key ID, whichever identity `actor` resolves to. Populated only when `api_key_id` is in `group_by[]`; null for usage not authenticated by an API key.

  - `claude_project_id: string or null`

    claude.ai Project the usage ran in, as its Project ID (for example `claude_proj_...` or `chan_...`), never the Project name. Claude Enterprise organizations only: where the organization can't use this dimension, a request that groups or filters by it returns a 400 error. Null unless `claude_project_id` is in `group_by[]`; also null for usage outside a Project, for products that do not record a Project, for most usage from before Project IDs were captured, and for some usage that had no Project assigned when it ran.

    Grouping by it cannot be combined with `group_by[]=rbac_group_id` or the `rbac_group_ids[]` filter. When a request groups only by `claude_project_id`, by Project tags, or by both (on `/cost`, `cost_type` and `token_type` don't count as other dimensions), the date range may span at most 3 days with `time_bucket_width` set to `1h` and at most 6 hours with `1m`; a parent organization's API key can group by `claude_project_id` only with daily buckets or no buckets, and can't group by a Project tag. Grouping by `claude_project_id` or a Project tag together with any other dimension requires daily buckets or no buckets, an `ending_at`, and a date range of at most 3 days; a parent organization's API key can't group that way.

  - `claude_tag_category: BetaAnalyticsClaudeTagCategory or null`

    Claude Tag (Claude in Slack) spend category: `engaged` (a person addressed Claude in a channel or thread), `proactive` (Claude responded without being addressed), `scheduled` (a scheduled routine ran), `monitoring` (Claude watching a channel it was asked to monitor), or `dm` (direct messages with Claude). Populated only when `claude_tag_category` is in `group_by[]`; null for usage that is not Claude Tag. New categories may be added over time.

    - `"dm"`

    - `"engaged"`

    - `"monitoring"`

    - `"proactive"`

    - `"scheduled"`

  - `claude_tag_user_id: string or null`

    Slack user ID (for example `U0123ABCDEF`), not a claude.ai user ID, of the member the Claude Tag (Claude in Slack) usage is attributed to. Populated only when `claude_tag_user_id` is in `group_by[]`; null for usage that is not Claude Tag and for Claude Tag usage that is not attributed to a single user (for example `monitoring`, and `proactive` usage Claude initiated), so per-user rows can sum to less than the Claude Tag total. Cannot be combined with `group_by[]=rbac_group_id` or the `rbac_group_ids[]` filter.

  - `context_window: BetaAnalyticsContextWindow or null`

    Context-window pricing tier of the usage or cost. Null unless `context_window` is in `group_by[]`; it can also be null on grouped rows with no context-window tier, such as code execution.

    - `"0-200k"`

    - `"200k-1M"`

  - `cost_type: BetaAnalyticsGroupedCostType or null`

    Cost component this row covers; null when the row reports the combined total.

    - `"code_execution"`

    - `"session_usage"`

    - `"tokens"`

    - `"web_search"`

  - `deployment_id: string or null`

    Deployment that started the Claude Managed Agents session. Populated only when `deployment_id` is in `group_by[]`; null for usage outside a managed session and for sessions no deployment started.

  - `environment_id: string or null`

    Claude Managed Agents environment the session ran in. Populated only when `environment_id` is in `group_by[]`; null for usage outside a managed session.

  - `inference_geo: BetaAnalyticsUsageCostInferenceGeo or null`

    Inference region of the usage or cost. Null unless `inference_geo` is in `group_by[]`; it can also be null on grouped rows where the region is not set (the rows that `inference_geos[]=not_available` matches).

    - `"global"`

    - `"us"`

  - `model: string or null`

    Model that produced the usage or cost, as a model name in the form the `models[]` filter accepts (for example, `claude-opus-5-5`). Null unless `model` is in `group_by[]`; it can also be null on grouped rows whose usage or cost is not attributed to a specific model, such as code execution or some flat fees.

  - `organization_id: string or null`

    UUID of the child organization the usage belongs to, on a parent organization's report across its children. Null unless `organization_id` is in `group_by[]`.

  - `product: string or null`

    Product surface that produced the usage or cost. Null unless `product` is in `group_by[]`; it can also be null on grouped rows whose usage cannot be attributed to a known surface. Values include `chat`, `claude_code`, `cowork`, `office_agent`, `claude_in_chrome`, `claude_design`, `claude_tag`, `chat_cowork_unified`, `claude_meetings`, `science`, and `cc_security_autopatch`. Some unattributed usage is reported as `other`.

    `claude_tag` is Claude Tag, the Claude product in Slack. `chat_cowork_unified` is Chat and Cowork unified, Cowork's features inside claude.ai chat: chat and Cowork usage by a member who has it turned on is reported under this value instead of `chat` or `cowork`. It is accepted as a filter only where Chat and Cowork unified is available.

    `claude_meetings` is work that Claude Meetings runs for the organization rather than for a user account. Some of that work is reported under `claude_code` instead, including work from before the organization's reports began to show `claude_meetings`. Other Claude Meetings usage, such as Claude using a member's connectors in a meeting, is reported as the member's own usage and not under `claude_meetings`.

    `science` is Claude Science. Use of the Claude Science plugin in chat and Cowork can be reported under `chat`, `cowork`, or `chat_cowork_unified` instead. `cc_security_autopatch` is work that Claude Security runs for the organization.

  - `rbac_group_id: string or null`

    RBAC group (team) the usage is attributed to, as a public tagged `rbac_group_...` ID. The activity resources use the same form for this key, so a team has one ID across resources, and the ID round-trips as an `rbac_group_ids[]` filter value. Populated only when `rbac_group_id` is in `group_by[]`. Any-membership semantics: a user in several groups contributes their full usage to each of those groups' rows, so the named-group rows overlap and their sum can exceed the organization total. A null value marks the single unassigned row: users in no group on that (UTC) day. For the true organization total, run the same query without `group_by[]`.

  - `service_tier: BetaAnalyticsServiceTier or null`

    Service tier the usage was served at. Populated only when `service_tier` is in `group_by[]`; null for usage with no service tier (for example, code execution).

    - `"batch"`

    - `"flex"`

    - `"flex_discount"`

    - `"priority"`

    - `"priority_on_demand"`

    - `"standard"`

  - `session_id: string or null`

    Claude Managed Agents session that incurred the usage. Populated only when `session_id` is in `group_by[]`; null for usage outside a managed session.

  - `slack_channel_id: string or null`

    Slack channel the usage originated from. Populated only when `slack_channel_id` is in `group_by[]`; null for usage outside Slack, for some Claude Tag usage that has no channel recorded, and for usage recorded before channel attribution was enabled.

  - `speed: BetaAnalyticsSpeed or null`

    Inference speed mode of the usage or cost: `fast` or `standard`. Null unless `speed` is in `group_by[]`.

    - `"fast"`

    - `"standard"`

  - `tags: map[map[string]] or null`

    The row's value for each tag in `group_by[]`, under its namespace, as in `{"claude_project": {"cost_code": "CC4410"}}`. A value is null for usage with no value for that key. Keys match case-insensitively, so a row's key can differ in case from the key you sent. Under `claude_apps`, a value that isn't one of the key's values appears as `anthropic:unknown:<id>`, where `<id>` is the value's ID, or as `anthropic:unknown` if it has no ID. You can filter on these labels. Null unless a tag is in `group_by[]`.

  - `token_type: BetaAnalyticsTokenType or null`

    Token type when `cost_type` is `tokens`; null otherwise.

    - `"cache_creation.ephemeral_1h_input_tokens"`

    - `"cache_creation.ephemeral_5m_input_tokens"`

    - `"cache_read_input_tokens"`

    - `"output_tokens"`

    - `"uncached_input_tokens"`

  - `user_profile_id: string or null`

    User profile the usage was attributed to, as a tagged `uprof_` ID. Populated only when `user_profile_id` is in `group_by[]`; null for usage that named no profile.

  - `workspace_id: string or null`

    Workspace the usage occurred in, as a tagged workspace ID, including a Claude Platform organization's default workspace. Populated only when `workspace_id` is in `group_by[]`; null for usage in a Claude Enterprise organization's default workspace, which is its only workspace.
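
The date-range limits on `claude_project_id` can be checked before a request is sent. This sketch covers only those limits, and only for an API key that does not belong to a parent organization; `project_range_ok` is hypothetical, and `none` is the helper's own label for an omitted `time_bucket_width` rather than an API value.

```bash
# Hypothetical pre-flight check for grouping by claude_project_id.
# Usage: project_range_ok BUCKET HOURS OTHER_DIMS HAS_ENDING_AT
#   BUCKET         1m, 1h, 1d, or none (none means time_bucket_width is omitted)
#   HOURS          length of the date range in whole hours
#   OTHER_DIMS     yes if grouped by anything besides Project ID, Project tags,
#                  cost_type, or token_type
#   HAS_ENDING_AT  yes if ending_at is set
project_range_ok() {
  local bucket="$1" hours="$2" other_dims="$3" has_ending="$4"
  if [ "$other_dims" = yes ]; then
    # Needs daily buckets or none, an ending_at, and at most 3 days.
    case "$bucket" in
      1d|none) ;;
      *) return 1 ;;
    esac
    [ "$has_ending" = yes ] && [ "$hours" -le 72 ]
    return
  fi
  case "$bucket" in
    1h) [ "$hours" -le 72 ] ;;  # at most 3 days
    1m) [ "$hours" -le 6 ] ;;   # at most 6 hours
    *) return 0 ;;              # no Project-specific limit is stated
  esac
}
```

For example, `project_range_ok 1m 7 no yes` fails because a 7-hour range exceeds the 6-hour limit for `1m` buckets.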

### Beta Analytics Cost Group By

- `BetaAnalyticsCostGroupBy = "actor" or "actor_type" or "agent_id" or 20 more`

  - `"actor"`

  - `"actor_type"`

  - `"agent_id"`

  - `"api_key_id"`

  - `"claude_project_id"`

  - `"claude_tag_category"`

  - `"claude_tag_user_id"`

  - `"context_window"`

  - `"cost_type"`

  - `"deployment_id"`

  - `"environment_id"`

  - `"inference_geo"`

  - `"model"`

  - `"organization_id"`

  - `"product"`

  - `"rbac_group_id"`

  - `"service_tier"`

  - `"session_id"`

  - `"slack_channel_id"`

  - `"speed"`

  - `"token_type"`

  - `"user_profile_id"`

  - `"workspace_id"`
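
A request can group by several of these values at once. The sketch below assumes that `group_by[]` is repeated once per dimension, as the bracketed name suggests; `cost_by` is a hypothetical helper.

```bash
# Hypothetical helper. Usage: cost_by STARTING_AT [DIMENSION...]
# Assumes group_by[] is repeated once per dimension.
cost_by() {
  local start="$1" dim
  shift
  # Replace each dimension in "$@" with a -d "group_by[]=..." pair.
  for dim in "$@"; do
    set -- "$@" -d "group_by[]=$dim"
    shift
  done
  curl -sS -G https://api.anthropic.com/v1/organizations/analytics/cost \
      -H 'anthropic-version: 2026-10-21' \
      -H 'anthropic-beta: analytics-usage-cost-2026-08-24' \
      -H "Authorization: Bearer $ANTHROPIC_API_KEY" \
      -d "starting_at=$start" \
      "$@"
}
```

`cost_by 2026-09-01T00:00:00Z model token_type` requests one row per model and token type. Because `rbac_group_id` rows overlap, take the organization total from a call with no dimensions rather than by summing team rows.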

### Beta Analytics Cost Item

- `BetaAnalyticsCostItem object`

  - `cost: BetaAnalyticsCostMetrics`

    Cost for this row.

    - `amount: string`

      Amount (post-discount, pre-credit) in fractional cents (minor units); for example, `"41280.000000"` is 412.80 USD.

    - `currency: string`

      Currency code for the cost amount. Currently always `"USD"`.

      default: USD

    - `list_amount: string`

      List-price amount (pre-discount) in fractional cents.

    - `requests: number or null`

      Number of API requests in this row's scope. Null when `group_by[]` includes `cost_type` or `token_type` (the count has no per-component attribution; read it from the ungrouped response). For sandbox (code execution) events, this counts execution spans rather than HTTP requests; these rows have `product: null`.

  - `ending_at: string`

    End of the period this row covers (exclusive), as an RFC 3339 UTC timestamp: the end of the row's time bucket when a time-bucket width is set; otherwise the requested `ending_at` (or, when omitted, the earlier of now and `starting_at` plus 31 days) rounded down to the hour, because without a time bucket the report covers whole hours.

    format: date-time

  - `group: BetaAnalyticsCostGroup`

    The dimension values this row's cost is broken out by.

    - `actor: BetaAnalyticsActor or null`

      The identity the usage is attributed to: the user if one is attributed, else the service account, else the federated (cloud-platform) identity, else the API key. Populated only when `actor` is in `group_by[]`; null for usage with no attributable identity, and for users' and federated identities' usage when the reader is a member who can see only some workspaces. Distinct identities that the server cannot render are also null, each in its own row.

      - `BetaAnalyticsReportUserActor object`

        - `type: "user_actor"`

          Actor type. Always `"user_actor"`.

        - `deleted: boolean`

          True when the account has been deleted, or when the user is no longer a member of the organization or its associated organizations (for example, their membership was removed or they were deprovisioned via your identity provider). `email_address` and `name` follow the rules described on those fields. The `user_id` is still populated for reconciliation.

        - `email_address: string or null`

          The user's current email address, including for most users who are no longer members of the organization. Null when the account has been deleted and for system-minted service accounts. Can also be withheld (null) for a user who is no longer a member.

        - `name: string or null`

          The user's current full name. `"Deleted User"` when the account has been deleted, or when the user is no longer a member and the organization hides removed users' names. Otherwise null when the user has not set one, or when `email_address` is withheld.

        - `user_id: string`

          Tagged user ID.

      - `BetaAnalyticsServiceAccountActor object`

        - `type: "service_account_actor"`

        - `service_account_id: string`

          Tagged service account ID.

      - `BetaAnalyticsFederatedActor object`

        - `type: "federated_actor"`

        - `provider: BetaAnalyticsFederatedActorProvider`

          The trusted provider that asserted the caller's identity.

          - `BetaAnalyticsFederatedActorAWSProvider object`

            - `type: "aws"`

            - `account_id: string`

              The AWS account the organization is bound to.

            - `signed_principal: string`

              The AWS-signed ARN of the IAM principal that made the requests.

          - `BetaAnalyticsFederatedActorAzureProvider object`

            - `type: "azure"`

            - `subscription_id: string`

              The Azure subscription the organization is bound to.

          - `BetaAnalyticsFederatedActorGCPProvider object`

            - `type: "gcp"`

            - `project_number: string`

              The Google Cloud project the organization is bound to.

          - `BetaAnalyticsFederatedActorOIDCProvider object`

            - `type: "oidc"`

            - `issuer: string or null`

              The federation issuer's URL.

        - `subject: string or null`

          The provider's identifier for the caller: on `aws`, the IAM principal ARN (one role is one actor across its sessions); on `gcp`, the caller's IAM principal identifier as Google Cloud reports it, such as `serviceAccount:<email>`, `user:<email>`, or a `principal://...` URI.

      - `BetaAnalyticsAPIActor object`

        - `type: "api_actor"`

        - `api_key_id: string`

          Tagged API key ID.

    - `actor_type: BetaAnalyticsActorType or null`

      Kind of identity the usage is attributed to; matches `actor.type` when `actor` is set. Populated only when `actor_type` is in `group_by[]`.

      - `"api_actor"`

      - `"federated_actor"`

      - `"service_account_actor"`

      - `"user_actor"`

    - `agent_id: string or null`

      Claude Managed Agents agent whose session incurred the usage. Populated only when `agent_id` is in `group_by[]`; null for usage outside a managed session.

    - `api_key_id: string or null`

      API key that authenticated the requests, as a tagged API key ID, whichever identity `actor` resolves to. Populated only when `api_key_id` is in `group_by[]`; null for usage not authenticated by an API key.

    - `claude_project_id: string or null`

      claude.ai Project the usage ran in, as its Project ID (for example `claude_proj_...` or `chan_...`), never the Project name. Claude Enterprise organizations only: where the organization can't use this dimension, a request that groups or filters by it returns a 400 error. Null unless `claude_project_id` is in `group_by[]`; also null for usage outside a Project, for products that do not record a Project, for most usage from before Project IDs were captured, and for some usage that had no Project assigned when it ran.

      Grouping by it cannot be combined with `group_by[]=rbac_group_id` or the `rbac_group_ids[]` filter. When a request groups only by `claude_project_id`, by Project tags, or by both (on `/cost`, `cost_type` and `token_type` don't count as other dimensions), the date range may span at most 3 days with `time_bucket_width` set to `1h` and at most 6 hours with `1m`; a parent organization's API key can group by `claude_project_id` only with daily buckets or no buckets, and can't group by a Project tag. Grouping by `claude_project_id` or a Project tag together with any other dimension requires daily buckets or no buckets, an `ending_at`, and a date range of at most 3 days; a parent organization's API key can't group that way.

    - `claude_tag_category: BetaAnalyticsClaudeTagCategory or null`

      Claude Tag (Claude in Slack) spend category: `engaged` (a person addressed Claude in a channel or thread), `proactive` (Claude responded without being addressed), `scheduled` (a scheduled routine ran), `monitoring` (Claude watching a channel it was asked to monitor), or `dm` (direct messages with Claude). Populated only when `claude_tag_category` is in `group_by[]`; null for usage that is not Claude Tag. New categories may be added over time.

      - `"dm"`

      - `"engaged"`

      - `"monitoring"`

      - `"proactive"`

      - `"scheduled"`

    - `claude_tag_user_id: string or null`

      Slack user ID (for example `U0123ABCDEF`), not a claude.ai user ID, of the member the Claude Tag (Claude in Slack) usage is attributed to. Populated only when `claude_tag_user_id` is in `group_by[]`; null for usage that is not Claude Tag and for Claude Tag usage that is not attributed to a single user (for example `monitoring`, and `proactive` usage Claude initiated), so per-user rows can sum to less than the Claude Tag total. Cannot be combined with `group_by[]=rbac_group_id` or the `rbac_group_ids[]` filter.

    - `context_window: BetaAnalyticsContextWindow or null`

      Context-window pricing tier of the usage or cost. Null unless `context_window` is in `group_by[]`; it can also be null on grouped rows with no context-window tier, such as code execution.

      - `"0-200k"`

      - `"200k-1M"`

    - `cost_type: BetaAnalyticsGroupedCostType or null`

      Cost component this row covers; null when the row reports the combined total.

      - `"code_execution"`

      - `"session_usage"`

      - `"tokens"`

      - `"web_search"`

    - `deployment_id: string or null`

      Deployment that started the Claude Managed Agents session. Populated only when `deployment_id` is in `group_by[]`; null for usage outside a managed session and for sessions no deployment started.

    - `environment_id: string or null`

      Claude Managed Agents environment the session ran in. Populated only when `environment_id` is in `group_by[]`; null for usage outside a managed session.

    - `inference_geo: BetaAnalyticsUsageCostInferenceGeo or null`

      Inference region of the usage or cost. Null unless `inference_geo` is in `group_by[]`; it can also be null on grouped rows where the region is not set (the rows that `inference_geos[]=not_available` matches).

      - `"global"`

      - `"us"`

    - `model: string or null`

      Model that produced the usage or cost, as a model name in the form the `models[]` filter accepts (for example, `claude-opus-5-5`). Null unless `model` is in `group_by[]`; it can also be null on grouped rows whose usage or cost is not attributed to a specific model, such as code execution or some flat fees.

    - `organization_id: string or null`

      UUID of the child organization the usage belongs to, on a parent organization's report across its children. Null unless `organization_id` is in `group_by[]`.

    - `product: string or null`

      Product surface that produced the usage or cost. Null unless `product` is in `group_by[]`; it can also be null on grouped rows whose usage cannot be attributed to a known surface. Values include `chat`, `claude_code`, `cowork`, `office_agent`, `claude_in_chrome`, `claude_design`, `claude_tag`, `chat_cowork_unified`, `claude_meetings`, `science`, and `cc_security_autopatch`. Some unattributed usage is reported as `other`.

      `claude_tag` is Claude Tag, the Claude product in Slack. `chat_cowork_unified` is Chat and Cowork unified, Cowork's features inside claude.ai chat: chat and Cowork usage by a member who has it turned on is reported under this value instead of `chat` or `cowork`. It is accepted as a filter only where Chat and Cowork unified is available.

      `claude_meetings` is work that Claude Meetings runs for the organization rather than for a user account. Some of that work is reported under `claude_code` instead, including work from before the organization's reports began to show `claude_meetings`. Other Claude Meetings usage, such as Claude using a member's connectors in a meeting, is reported as the member's own usage and not under `claude_meetings`.

      `science` is Claude Science. Use of the Claude Science plugin in chat and Cowork can be reported under `chat`, `cowork`, or `chat_cowork_unified` instead. `cc_security_autopatch` is work that Claude Security runs for the organization.

    - `rbac_group_id: string or null`

      RBAC group (team) the usage is attributed to, as a public tagged `rbac_group_...` ID. The activity resources use the same form for this key, so a team has one ID across resources, and the ID round-trips as an `rbac_group_ids[]` filter value. Populated only when `rbac_group_id` is in `group_by[]`. Any-membership semantics: a user in several groups contributes their full usage to each of those groups' rows, so the named-group rows overlap and their sum can exceed the organization total. A null value marks the single unassigned row: users in no group on that (UTC) day. For the true organization total, run the same query without `group_by[]`.

    - `service_tier: BetaAnalyticsServiceTier or null`

      Service tier the usage was served at. Populated only when `service_tier` is in `group_by[]`; null for usage with no service tier (for example, code execution).

      - `"batch"`

      - `"flex"`

      - `"flex_discount"`

      - `"priority"`

      - `"priority_on_demand"`

      - `"standard"`

    - `session_id: string or null`

      Claude Managed Agents session that incurred the usage. Populated only when `session_id` is in `group_by[]`; null for usage outside a managed session.

    - `slack_channel_id: string or null`

      Slack channel the usage originated from. Populated only when `slack_channel_id` is in `group_by[]`; null for usage outside Slack, for some Claude Tag usage that has no channel recorded, and for usage recorded before channel attribution was enabled.

    - `speed: BetaAnalyticsSpeed or null`

      Inference speed mode of the usage or cost: `fast` or `standard`. Null unless `speed` is in `group_by[]`.

      - `"fast"`

      - `"standard"`

    - `tags: map[map[string]] or null`

      The row's value for each tag in `group_by[]`, under its namespace, as in `{"claude_project": {"cost_code": "CC4410"}}`. A value is null for usage with no value for that key. Keys match case-insensitively, so a row's key can differ in case from the key you sent. Under `claude_apps`, a value that isn't one of the key's values appears as `anthropic:unknown:<id>`, where `<id>` is the value's ID, or as `anthropic:unknown` if it has no ID. You can filter on these labels. Null unless a tag is in `group_by[]`.

    - `token_type: BetaAnalyticsTokenType or null`

      Token type when `cost_type` is `tokens`; null otherwise.

      - `"cache_creation.ephemeral_1h_input_tokens"`

      - `"cache_creation.ephemeral_5m_input_tokens"`

      - `"cache_read_input_tokens"`

      - `"output_tokens"`

      - `"uncached_input_tokens"`

    - `user_profile_id: string or null`

      User profile the usage was attributed to, as a tagged `uprof_` ID. Populated only when `user_profile_id` is in `group_by[]`; null for usage that named no profile.

    - `workspace_id: string or null`

      Workspace the usage occurred in, as a tagged workspace ID, including a Claude Platform organization's default workspace. Populated only when `workspace_id` is in `group_by[]`; null for usage in a Claude Enterprise organization's default workspace, which is its only workspace.

  - `starting_at: string`

    Start of the period this row covers (inclusive), as an RFC 3339 UTC timestamp: the start of the row's time bucket when a time-bucket width is set, otherwise the requested `starting_at` rounded down to the hour.

    format: date-time
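
When no time-bucket width is set, the row's `starting_at` and `ending_at` follow from the request by simple arithmetic. This sketch reproduces those rules on Unix epoch seconds; `row_period` is a hypothetical helper, not the server's implementation.

```bash
# Hypothetical helper for rows without a time bucket.
# Usage: row_period START NOW [END]   (all in epoch seconds)
# Prints the row's start (inclusive) and end (exclusive).
row_period() {
  local start="$1" now="$2" end="${3:-}"
  # A requested time in the last second of a minute counts as the next minute.
  if [ $((start % 60)) -eq 59 ]; then
    start=$((start + 1))
  fi
  if [ -n "$end" ] && [ $((end % 60)) -eq 59 ]; then
    end=$((end + 1))
  fi
  if [ -z "$end" ]; then
    # ending_at omitted: the earlier of now and start plus 31 days.
    end=$((start + 31 * 86400))
    if [ "$now" -lt "$end" ]; then
      end=$now
    fi
  fi
  # Round both bounds down to the hour.
  echo "$((start - start % 3600)) $((end - end % 3600))"
}
```

Since both bounds round down, an `ending_at` of 10:59:00 yields a row that ends at 10:00, while 10:59:59 counts as 11:00 and yields a row that ends at 11:00.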

### Beta Analytics Cost Metrics

- `BetaAnalyticsCostMetrics object`

  The cost of one row.

  - `amount: string`

    Amount (post-discount, pre-credit) in fractional cents (minor units); for example, `"41280.000000"` is 412.80 USD.

  - `currency: string`

    Currency code for the cost amount. Currently always `"USD"`.

    default: USD

  - `list_amount: string`

    List-price amount (pre-discount) in fractional cents.

  - `requests: number or null`

    Number of API requests in this row's scope. Null when `group_by[]` includes `cost_type` or `token_type` (the count has no per-component attribution; read it from the ungrouped response). For sandbox (code execution) events, this counts execution spans rather than HTTP requests; these rows have `product: null`.
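
Both amounts are in cents, so they are divided by 100 for display in USD. The sketch below does that for the values in the example response and derives an effective discount from the two fields; `format_cost` and the discount figure are illustrative and are not returned by the API.

```bash
# Hypothetical helper. Usage: format_cost AMOUNT LIST_AMOUNT (both in cents)
format_cost() {
  LC_ALL=C awk -v amount="$1" -v list="$2" 'BEGIN {
    # Derived value: share of the list price removed by discounts.
    discount = (list > 0) ? (1 - amount / list) * 100 : 0
    printf "amount=$%.2f list=$%.2f discount=%.1f%%\n", amount / 100, list / 100, discount
  }'
}

format_cost 41280.000000 51600.000000
# amount=$412.80 list=$516.00 discount=20.0%
```

`awk` uses floating-point numbers, which is adequate for display; for reconciliation, parse the strings with a decimal type and round only the final total.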

### Beta Analytics Cost Order By

- `BetaAnalyticsCostOrderBy = "amount" or "list_amount" or "time"`

  - `"amount"`

  - `"list_amount"`

  - `"time"`