---
title: Cost Report
url: https://platform.claude.com/docs/en/api/beta/organization/cost_report
---

# Cost Report

## Get Cost Report

**GET** `/v1/organizations/cost_report`

[Legacy] Get a report of your organization's Claude API costs in USD, aggregated into daily buckets.

This endpoint is part of the legacy Usage and Cost API. For new integrations, use [`GET /v1/organizations/analytics/cost`](https://platform.claude.com/docs/en/api/beta/organization/analytics/cost/list?sdk=http) in the Usage and Cost Analytics API instead. To move an existing integration, see [Migrate from the Usage and Cost API](https://platform.claude.com/docs/en/manage-claude/usage-cost-analytics-api?sdk=http#migrate-from-usage-cost-api).

### Query parameters

- `starting_at: string`

  Time buckets that start on or after this RFC 3339 timestamp will be returned.
  Each time bucket will be snapped to the start of the minute/hour/day in UTC.

  format: date-time

- `bucket_width: optional "1d"`

  Time granularity of the response data. The only accepted value is `1d` (one day).

  default: 1d

- `ending_at: optional string`

  Returns time buckets that end before this RFC 3339 timestamp.

  format: date-time

- `"group_by[]": optional array of "description" or "workspace_id"`

  Group the cost items in each time bucket by any subset of the following options.

  - `"description"`

  - `"workspace_id"`

- `limit: optional number`

  Maximum number of time buckets to return in the response.

  default: 7, minimum: 1, maximum: 31

- `page: optional string`

  Optionally set to the `next_page` token from the previous response.
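
The parameters above can be combined in a single request. The following is a minimal sketch that asks for a date range grouped by both options. The helper name `cost_report_range` is hypothetical, the headers are copied from the example request on this page, and sending an array by repeating the `group_by[]` key is an assumption.

```bash
# Hypothetical helper. Usage: cost_report_range STARTING_AT ENDING_AT
cost_report_range() {
  # -G sends every data field in the query string of a GET request.
  # --data-urlencode escapes the timestamps, e.g. the "+" in a "+02:00" offset.
  # Assumption: array values are sent by repeating the group_by[] key.
  curl -sS -G https://api.anthropic.com/v1/organizations/cost_report \
      -H 'anthropic-version: 2026-10-21' \
      -H "Authorization: Bearer $ANTHROPIC_API_KEY" \
      --data-urlencode "starting_at=$1" \
      --data-urlencode "ending_at=$2" \
      -d 'bucket_width=1d' \
      -d 'group_by[]=description' \
      -d 'group_by[]=workspace_id' \
      -d 'limit=31'
}
```

For example, `cost_report_range 2025-08-01T00:00:00Z 2025-08-15T00:00:00Z` requests the first half of August 2025. Whether a bucket that ends exactly at `ending_at` is included is worth confirming against a live response.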

### Headers

- `"anthropic-version": optional string`

  The version of the Claude API you want to use.

  For details and the version history, see [API versioning](https://platform.claude.com/docs/en/api/versioning?sdk=http).

- `"anthropic-beta": optional array of AnthropicBeta`

  Optional header to specify the beta version(s) you want to use.

  - `string`

  - `"computer-use-2024-10-22"`

  - `"computer-use-2025-01-24"`

  - `"output-128k-2025-02-19"`

  - `"mcp-client-2025-04-04"`

  - `"mcp-client-2025-11-20"`

  - `"dev-full-thinking-2025-05-14"`

  - `"interleaved-thinking-2025-05-14"`

  - `"code-execution-2025-05-22"`

  - `"context-1m-2025-08-07"`

  - `"context-management-2025-06-27"`

  - `"model-context-window-exceeded-2025-08-26"`

  - `"fast-mode-2026-02-01"`

  - `"output-300k-2026-03-24"`

  - `"user-profiles-2026-03-24"`

  - `"user-profiles-2026-08-18"`

  - `"user-profiles-2026-09-04"`

  - `"advisor-tool-2026-03-01"`

  - `"managed-agents-2026-04-01"`

  - `"dreaming-2026-04-21"`

  - `"thinking-token-count-2026-05-13"`

  - `"server-side-fallback-2026-06-01"`

  - `"server-side-fallback-2026-07-01"`

  - `"fallback-credit-2026-06-01"`

  - `"fallback-credit-2026-07-01"`

  - `"agent-memory-2026-07-22"`

  - `"mid-conversation-tool-changes-2026-07-01"`

  - `"compact-2026-01-12"`

  - `"computer-use-2025-11-24"`

  - `"mcp-tunnels-2026-06-22"`

  - `"structured-outputs-2025-11-13"`

  - `"task-budgets-2026-03-13"`

  - `"thinking-display-updates-2026-08-18"`

  - `"mid-conversation-output-config-2026-07-01"`

  - `"thinking-binding-controls-2026-08-01"`

  - `"mid-conversation-system-clear-at-2026-08-21"`

  - `"compact-2026-09-04"`

  - `"inline-tools-2026-09-15"`

  - `"mcp-client-2026-09-15"`

  - `"ce-plugins-2026-09-01"`

  - `"spend-limit-reads-2026-09-26"`

  - `"telemetry-destinations-2026-08-11"`

  - `"webhooks-2026-10-07"`

  - `"admin-user-sign-out-2026-10-08"`

  - `"message-threads-2026-08-12"`

  - `"analytics-usage-cost-2026-08-24"`

  - `"experimental-claude-tag-2026-10-21"`

  - `"admin-ip-allowlist-2026-10-22"`

  - `"ce-claude-code-managed-settings-2026-10-06"`

  - `"ce-connectors-2026-09-16"`

  - `"ce-project-tags-2026-10-09"`

  - `"efs-2026-10-01"`

  - `"google-managed-data-controls-2026-09-01"`

  - `"mcp-client-2026-11-21"`

  - `"platform-efs-attestation-2026-11-05"`

  - `"resumption-2026-10-08"`

  - `"thinking-display-titles-2026-12-01"`

  - `"user-profiles-billing-2026-10-01"`

### Returns

- `BetaCostReport object`

  - `data: array of object`

    List of time buckets for this page, oldest first: one per `bucket_width` interval, including intervals with no costs (their `results` list is empty). A page holds at most `limit` buckets.

    - `ending_at: string`

      End of the time bucket (exclusive) in RFC 3339 format.

      format: date-time

    - `results: array of object`

      List of cost items for this time bucket. There may be multiple items if one or more `group_by[]` parameters are specified.

      - `amount: string`

        Cost amount in the currency's smallest unit (e.g. cents), as a decimal string. For example, `"123.45"` in `"USD"` represents 123.45 cents, or `$1.2345` (about `$1.23`).

      - `context_window: BetaAnalyticsContextWindow or null`

        Input context window used. `null` for non-token costs or when not grouping by description.

        - `"0-200k"`

        - `"200k-1M"`

      - `cost_type: "code_execution" or "session_usage" or "tokens" or "web_search" or null`

        Type of cost. `null` if not grouping by description.

        - `"code_execution"`

        - `"session_usage"`

        - `"tokens"`

        - `"web_search"`

      - `currency: string`

        Currency code for the cost amount. Currently always `"USD"`.

      - `description: string or null`

        Description of the cost item. `null` if not grouping by description.

      - `inference_geo: BetaAnalyticsInferenceGeoFilter or null`

        Inference geo used. Matches the requests' `inference_geo` parameter if set, otherwise the workspace's `default_inference_geo`.
        For models that do not support specifying `inference_geo`, the value is `"not_available"`. Always `null` if not grouping by inference geo.

        - `"global"`

        - `"not_available"`

        - `"us"`

      - `model: string or null`

        Model name used. `null` if not grouping by description, for non-token costs, or for token costs with no model ID.

      - `service_tier: "batch" or "standard" or null`

        Service tier used. `null` for non-token costs or when not grouping by description.

        - `"batch"`

        - `"standard"`

      - `speed: "standard" or "fast" or null`

        Speed used. `null` for non-token costs or when not grouping by description.

        - `"standard"`

        - `"fast"`

      - `token_type: BetaAnalyticsTokenType or null`

        Type of token. `null` for non-token costs or when not grouping by description.

        - `"cache_creation.ephemeral_1h_input_tokens"`

        - `"cache_creation.ephemeral_5m_input_tokens"`

        - `"cache_read_input_tokens"`

        - `"output_tokens"`

        - `"uncached_input_tokens"`

      - `workspace_id: string or null`

        ID of the workspace this cost is associated with. `null` for the default workspace or when not grouping by workspace.

    - `starting_at: string`

      Start of the time bucket (inclusive) in RFC 3339 format.

      format: date-time

  - `has_more: boolean`

    Whether more results are available beyond this page.

  - `next_page: string or null`

    Opaque cursor for the next page, or `null` when `has_more` is false. Pass it as the `page` parameter in the next request.
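
To read a report longer than one page, a client can keep passing `next_page` back as `page` until it is `null`. The loop below is a minimal sketch of that pattern. The helper name `fetch_all_cost_pages` is hypothetical, and it assumes the original query parameters are resent with each page and that the cursor contains no double quotes.

```bash
# Hypothetical helper: print every page of the report from STARTING_AT onward.
fetch_all_cost_pages() {
  starting_at=$1
  page=''
  while :; do
    # Assumption: the original parameters are resent alongside the cursor.
    set -- --data-urlencode "starting_at=$starting_at"
    if [ -n "$page" ]; then
      # The cursor is opaque and may contain "=", so it is URL-encoded.
      set -- "$@" --data-urlencode "page=$page"
    fi

    # --fail makes curl exit non-zero on HTTP errors, which ends the loop.
    body=$(curl -sS --fail -G https://api.anthropic.com/v1/organizations/cost_report \
        -H 'anthropic-version: 2026-10-21' \
        -H "Authorization: Bearer $ANTHROPIC_API_KEY" \
        "$@") || return 1
    printf '%s\n' "$body"

    # Extract the quoted cursor; a null next_page yields an empty string.
    page=$(printf '%s\n' "$body" | sed -n 's/.*"next_page": *"\([^"]*\)".*/\1/p')
    [ -n "$page" ] || break
  done
}
```

Stopping on an empty cursor is equivalent to checking `has_more`, since `next_page` is `null` whenever `has_more` is false. The `sed` extraction keeps the sketch free of dependencies; a real JSON parser is sturdier.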

### Errors

Any method can also return the general [HTTP errors](https://platform.claude.com/docs/en/api/errors?sdk=http).

Each code below is the value of `error.details.error_code` in the response body.

- `report_page_too_large` (HTTP status 400)

  The requested page of the report has more usage than one page can hold. Send a lower `limit` and page through the rest.

- `too_many_report_groups` (HTTP status 400)

  A day in the report has usage in more groups than the report can return. The error message names the endpoint to use instead.
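
Of these two errors, `report_page_too_large` is the one a client can recover from by lowering `limit`. One way to handle it is sketched below. The helper name `fetch_first_page` is hypothetical, and halving `limit` on each retry is an illustrative choice rather than a documented requirement.

```bash
# Hypothetical helper. Usage: fetch_first_page STARTING_AT [LIMIT]
fetch_first_page() {
  starting_at=$1
  limit=${2:-31}
  while :; do
    # -w appends the HTTP status code on its own line after the body.
    response=$(curl -sS -G https://api.anthropic.com/v1/organizations/cost_report \
        -H 'anthropic-version: 2026-10-21' \
        -H "Authorization: Bearer $ANTHROPIC_API_KEY" \
        --data-urlencode "starting_at=$starting_at" \
        -d "limit=$limit" \
        -w '\n%{http_code}') || return 1
    http_status=$(printf '%s\n' "$response" | tail -n 1)
    body=$(printf '%s\n' "$response" | sed '$d')

    if [ "$http_status" = 200 ]; then
      printf '%s\n' "$body"
      return 0
    fi

    # Read error.details.error_code; assumes it is the only "error_code" key.
    code=$(printf '%s\n' "$body" | sed -n 's/.*"error_code": *"\([^"]*\)".*/\1/p')
    if [ "$code" = report_page_too_large ] && [ "$limit" -gt 1 ]; then
      # Illustrative choice: halve the page size (31, 15, 7, 3, 1) and retry.
      limit=$((limit / 2))
    else
      # Any other error, including too_many_report_groups, is reported as-is.
      printf '%s\n' "$body" >&2
      return 1
    fi
  done
}
```

The full body is written to standard error on failure so that the endpoint named in a `too_many_report_groups` message stays visible.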

### Example

```bash
curl -G https://api.anthropic.com/v1/organizations/cost_report \
    -H 'anthropic-version: 2026-10-21' \
    -H "Authorization: Bearer $ANTHROPIC_API_KEY" \
    -d 'starting_at=2024-10-30T23:58:27.427722Z'
```

#### Response (200)

```json
{
  "data": [
    {
      "ending_at": "2025-08-02T00:00:00Z",
      "results": [
        {
          "amount": "123.78912",
          "context_window": "0-200k",
          "cost_type": "tokens",
          "currency": "USD",
          "description": "Claude Opus 5.5 Usage - Input Tokens",
          "inference_geo": "global",
          "model": "claude-opus-5-5",
          "service_tier": "standard",
          "speed": "standard",
          "token_type": "cache_creation.ephemeral_1h_input_tokens",
          "workspace_id": "wrkspc_01AbCdEfGhJkLmNpQrStUvWx"
        }
      ],
      "starting_at": "2025-08-01T00:00:00Z"
    }
  ],
  "has_more": true,
  "next_page": "page_MjAyNS0wNS0xNFQwMDowMDowMFo="
}
```
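
Each `amount` is expressed in cents, so a dollar total needs a division by 100. The sketch below sums the `amount` fields of a response and rounds once at the end. The helper name `total_usd` is hypothetical, and the two sample inputs reuse the amounts shown on this page.

```bash
# Hypothetical helper: read response JSON on stdin, print the total in USD.
# Assumes every "amount" key in the input is a cost item amount in cents.
total_usd() {
  # Split on double quotes: field 4 of "amount": "123.45" is the number.
  grep -o '"amount": *"[^"]*"' |
    LC_ALL=C awk -F'"' '{ cents += $4 } END { printf "%.2f\n", cents / 100 }'
}

# 123.78912 + 123.45 = 247.23912 cents
printf '%s\n' '{"amount": "123.78912"}' '{"amount": "123.45"}' | total_usd
# prints: 2.47
```

Summing before rounding keeps the fractional cents of each item. `awk` uses floating-point arithmetic, so exact accounting would call for a decimal type instead.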

## Domain types

### Beta Cost Report

- `BetaCostReport object`

  - `data: array of object`

    List of time buckets for this page, oldest first: one per `bucket_width` interval, including intervals with no costs (their `results` list is empty). A page holds at most `limit` buckets.

    - `ending_at: string`

      End of the time bucket (exclusive) in RFC 3339 format.

      format: date-time

    - `results: array of object`

      List of cost items for this time bucket. There may be multiple items if one or more `group_by[]` parameters are specified.

      - `amount: string`

        Cost amount in the currency's smallest unit (e.g. cents), as a decimal string. For example, `"123.45"` in `"USD"` represents 123.45 cents, or `$1.2345` (about `$1.23`).

      - `context_window: BetaAnalyticsContextWindow or null`

        Input context window used. `null` for non-token costs or when not grouping by description.

        - `"0-200k"`

        - `"200k-1M"`

      - `cost_type: "code_execution" or "session_usage" or "tokens" or "web_search" or null`

        Type of cost. `null` if not grouping by description.

        - `"code_execution"`

        - `"session_usage"`

        - `"tokens"`

        - `"web_search"`

      - `currency: string`

        Currency code for the cost amount. Currently always `"USD"`.

      - `description: string or null`

        Description of the cost item. `null` if not grouping by description.

      - `inference_geo: BetaAnalyticsInferenceGeoFilter or null`

        Inference geo used. Matches the requests' `inference_geo` parameter if set, otherwise the workspace's `default_inference_geo`.
        For models that do not support specifying `inference_geo`, the value is `"not_available"`. Always `null` if not grouping by inference geo.

        - `"global"`

        - `"not_available"`

        - `"us"`

      - `model: string or null`

        Model name used. `null` if not grouping by description, for non-token costs, or for token costs with no model ID.

      - `service_tier: "batch" or "standard" or null`

        Service tier used. `null` for non-token costs or when not grouping by description.

        - `"batch"`

        - `"standard"`

      - `speed: "standard" or "fast" or null`

        Speed used. `null` for non-token costs or when not grouping by description.

        - `"standard"`

        - `"fast"`

      - `token_type: BetaAnalyticsTokenType or null`

        Type of token. `null` for non-token costs or when not grouping by description.

        - `"cache_creation.ephemeral_1h_input_tokens"`

        - `"cache_creation.ephemeral_5m_input_tokens"`

        - `"cache_read_input_tokens"`

        - `"output_tokens"`

        - `"uncached_input_tokens"`

      - `workspace_id: string or null`

        ID of the workspace this cost is associated with. `null` for the default workspace or when not grouping by workspace.

    - `starting_at: string`

      Start of the time bucket (inclusive) in RFC 3339 format.

      format: date-time

  - `has_more: boolean`

    Whether more results are available beyond this page.

  - `next_page: string or null`

    Opaque cursor for the next page, or `null` when `has_more` is false. Pass it as the `page` parameter in the next request.
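
Because `starting_at` is inclusive and `ending_at` is exclusive, each bucket is a half-open interval and a given instant falls in at most one bucket. The check below is a minimal sketch of that rule. The helper name `in_bucket` is hypothetical, and it assumes all three timestamps use the same UTC format (`YYYY-MM-DDThh:mm:ssZ`), so that string order matches time order.

```bash
# Hypothetical helper. Usage: in_bucket TIMESTAMP STARTING_AT ENDING_AT
# Succeeds when STARTING_AT <= TIMESTAMP < ENDING_AT.
# Assumption: identical UTC formats, so a string comparison is sufficient.
in_bucket() {
  LC_ALL=C awk -v t="$1" -v s="$2" -v e="$3" 'BEGIN { exit !(t >= s && t < e) }'
}

start=2025-08-01T00:00:00Z
end=2025-08-02T00:00:00Z
in_bucket "$start" "$start" "$end" && echo inside   # prints: inside
in_bucket "$end" "$start" "$end" || echo outside    # prints: outside
```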