---
title: Cost Report
url: https://platform.claude.com/docs/en/api/beta/organization/analytics/cost_report
---

# Cost Report

## Get Cost Over Time

**GET** `/v1/organizations/analytics/cost_report`

[Legacy] Get cost in USD over time across a date range.

Returns cost bucketed by minute, hour, or day, optionally broken down by one or more `group_by[]` dimensions, such as model or cost type. Available to organizations on a Claude Enterprise plan. Requires an API key with the `read:analytics` scope.

This endpoint is one of the legacy Claude Enterprise usage and cost reports. For new integrations, use [`GET /v1/organizations/analytics/cost`](https://platform.claude.com/docs/en/api/beta/organization/analytics/cost/list?sdk=http) in the Usage and Cost Analytics API instead. To move an existing integration, see [Migrate from the Claude Enterprise usage and cost reports](https://platform.claude.com/docs/en/manage-claude/usage-cost-analytics-api?sdk=http#migrate-from-enterprise-analytics-reports).

### Query parameters

- `starting_at: string`

  Start of range, inclusive, as an RFC 3339 timestamp with a time zone offset. Must be no earlier than 2026-01-01T00:00:00Z and, on the first page, must fall on a UTC day no more than 456 days before the current UTC day.

  format: date-time

- `bucket_width: optional "1d" or "1h" or "1m"`

  Time bucket granularity.

  default: 1d

  - `"1d"`

  - `"1h"`

  - `"1m"`

- `"claude_tag_categories[]": optional array of BetaAnalyticsClaudeTagCategory`

  Filter to Claude Tag (Claude in Slack) usage in specific spend categories. Usage with no category never matches. Use `group_by[]=claude_tag_category` to break out per-category values.

  maxItems: 100

  - `"dm"`

  - `"engaged"`

  - `"monitoring"`

  - `"proactive"`

  - `"scheduled"`

- `"claude_tag_user_ids[]": optional array of string`

  Filter to Claude Tag (Claude in Slack) usage attributed to specific Slack users, by Slack user ID (for example `U0123ABCDEF`), not claude.ai user ID. Usage that is not Claude Tag, and Claude Tag usage not attributed to a single user, never matches. Use `group_by[]=claude_tag_user_id` to break out per-user values.

  maxItems: 100

- `"context_windows[]": optional array of BetaAnalyticsContextWindow`

  Filter to specific context-window pricing tiers. Use `group_by[]=context_window` to break out per-tier values.

  maxItems: 100

  - `"0-200k"`

  - `"200k-1M"`

- `ending_at: optional string`

  End of range, exclusive. When omitted, defaults to the earlier of now and `starting_at` + 31 days. The range may span at most 31 days. A `starting_at` or `ending_at` in the last second of a minute, such as 23:59:59, counts as the start of the next minute.

  format: date-time

- `"group_by[]": optional array of "claude_tag_category" or "claude_tag_user_id" or "context_window" or 8 more`

  Dimensions to break each time bucket out by. Defaults to no grouping (one total per bucket). Each bucket reports at most its top 100 groups; a group beyond that cap has no row in that bucket (there is no remainder row), so grouped buckets are not exhaustive when a dimension has more than 100 distinct values.

  maxItems: 100

  - `"claude_tag_category"`

  - `"claude_tag_user_id"`

  - `"context_window"`

  - `"cost_type"`

  - `"inference_geo"`

  - `"model"`

  - `"product"`

  - `"rbac_group_id"`

  - `"slack_channel_id"`

  - `"speed"`

  - `"token_type"`

- `"inference_geos[]": optional array of BetaAnalyticsInferenceGeoFilter`

  Filter to specific inference regions. `not_available` matches rows where the region is unset. Use `group_by[]=inference_geo` to break out per-region values.

  maxItems: 100

  - `"global"`

  - `"not_available"`

  - `"us"`

- `limit: optional number`

  Maximum number of time buckets per page. Defaults and caps vary by `bucket_width` (`1d`: default 7, max 31; `1h`: default 24, max 168; `1m`: default 60, max 256).

  minimum: 1

- `"models[]": optional array of string`

  Models to include. Defaults to all models. Use `group_by[]=model` to break out per-model values.

  maxItems: 100

- `page: optional string`

  Opaque cursor from a previous response's `next_page` field.

- `"products[]": optional array of BetaAnalyticsProductFilter`

  Product surfaces to include. Defaults to all products. Use `group_by[]=product` to break out per-product values.

  maxItems: 100

  - `"chat"`

  - `"chat_cowork_unified"`

  - `"claude-tag"`

  - `"claude_code"`

  - `"claude_design"`

  - `"claude_in_chrome"`

  - `"claude_meetings"`

  - `"cowork"`

  - `"office_agent"`

  - `"science"`

- `"rbac_group_ids[]": optional array of string`

  Filter to usage attributed to specific RBAC groups. Accepts tagged RBAC group IDs (`rbac_group_...`) or bare group UUIDs. A row matches when the user belonged to any of the listed groups on the (UTC) day the usage occurred; usage with no group attribution never matches.

  maxItems: 100

- `"slack_channel_ids[]": optional array of string`

  Filter to usage originating from specific Slack channels. Use `group_by[]=slack_channel_id` to break out per-channel values.

  maxItems: 100

- `"speeds[]": optional array of "fast" or "standard"`

  Filter to fast or standard inference mode. Use `group_by[]=speed` to break out per-mode values.

  maxItems: 100

  - `"fast"`

  - `"standard"`

- `"user_ids[]": optional array of string`

  Filter to specific users by tagged user ID.

  maxItems: 100
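
The date rules for `starting_at` and `ending_at` can be applied before sending a request. This is a minimal sketch, assuming GNU `date` (for `date -d`). The helper names `earliest_start` and `range_windows` are hypothetical and not part of the API. The first computes the oldest start day a first page accepts, and the second splits a long period into windows of at most 31 days.

```bash
# Assumption: GNU date. Both function names are hypothetical.

# Prints the later of 2026-01-01 and (today - 456 days); $1 is today's UTC day as YYYY-MM-DD.
earliest_start() {
  local floor lookback
  floor=$(date -u -d 2026-01-01T00:00:00Z +%s) || return 1
  lookback=$(date -u -d "${1}T00:00:00Z" +%s) || return 1
  lookback=$((lookback - 456 * 86400))
  if [ "$lookback" -lt "$floor" ]; then lookback=$floor; fi
  date -u -d "@$lookback" +%Y-%m-%dT%H:%M:%SZ
}

# Prints one "starting_at ending_at" pair per line, each spanning at most 31 days.
range_windows() {
  local start end next
  start=$(date -u -d "$1" +%s) || return 1
  end=$(date -u -d "$2" +%s) || return 1
  while [ "$start" -lt "$end" ]; do
    next=$((start + 31 * 86400))
    # Clamp the last window to the requested end.
    if [ "$next" -gt "$end" ]; then next=$end; fi
    printf '%s %s\n' \
      "$(date -u -d "@$start" +%Y-%m-%dT%H:%M:%SZ)" \
      "$(date -u -d "@$next" +%Y-%m-%dT%H:%M:%SZ)"
    start=$next
  done
}

range_windows 2026-07-01T00:00:00Z 2026-09-15T00:00:00Z
# 2026-07-01T00:00:00Z 2026-08-01T00:00:00Z
# 2026-08-01T00:00:00Z 2026-09-01T00:00:00Z
# 2026-09-01T00:00:00Z 2026-09-15T00:00:00Z
```

Because `starting_at` is inclusive and `ending_at` is exclusive, each window can start exactly where the previous one ends without counting any interval twice. At the maximum `limit`, a full 31-day window fits in 1 page at `1d` (31 buckets), 5 pages at `1h` (744 buckets), and 175 pages at `1m` (44,640 buckets).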

### Headers

- `"anthropic-version": optional string`

  The version of the Claude API you want to use.

  Read more about [versioning and our version history](https://platform.claude.com/docs/en/api/versioning?sdk=http).

### Returns

- `data: array of BetaAnalyticsCostReportTimeBucket`

  Time buckets for this page, oldest first: one per `bucket_width` interval, including intervals with no data (their `results` list is empty). A page holds at most `limit` buckets.

  - `ending_at: string`

    End of the time bucket (exclusive) in RFC 3339 format.

    format: date-time

  - `results: array of BetaAnalyticsCostBucketedResult`

    Rows for this time bucket. Empty when the bucket has no data; otherwise a single combined row when `group_by[]` is omitted, or one row per group (subject to the per-bucket group cap described on the `group_by[]` parameter).

    - `amount: string`

      Amount (post-discount, pre-credit) in fractional cents.

    - `claude_tag_category: BetaAnalyticsClaudeTagCategory or null`

      Claude Tag (Claude in Slack) spend category: `engaged` (a person addressed Claude in a channel or thread), `proactive` (Claude responded without being addressed), `scheduled` (a scheduled routine ran), `monitoring` (Claude watched a channel it was asked to monitor), or `dm` (direct messages with Claude). Populated only when `claude_tag_category` is in `group_by[]`; null for usage that is not Claude Tag. New categories may be added over time.

      - `"dm"`

      - `"engaged"`

      - `"monitoring"`

      - `"proactive"`

      - `"scheduled"`

    - `claude_tag_user_id: string or null`

      Slack user ID (for example `U0123ABCDEF`), not a claude.ai user ID, of the member the Claude Tag (Claude in Slack) usage is attributed to. Populated only when `claude_tag_user_id` is in `group_by[]`; null for usage that is not Claude Tag and for Claude Tag usage that is not attributed to a single user (for example `monitoring` usage, and `proactive` usage that Claude initiated), so per-user rows can sum to less than the Claude Tag total. This dimension cannot be combined with `group_by[]=rbac_group_id` or the `rbac_group_ids[]` filter.

    - `context_window: BetaAnalyticsContextWindow or null`

      Context-window pricing tier of the usage or cost. Null unless `context_window` is in `group_by[]`; it can also be null on grouped rows with no context-window tier, such as code execution.

      - `"0-200k"`

      - `"200k-1M"`

    - `cost_type: BetaAnalyticsCostType or null`

      Cost component when `cost_type` is in `group_by[]`; null otherwise (`amount` is then the combined total).

      - `"code_execution"`

      - `"tokens"`

      - `"web_search"`

    - `currency: string`

      Currency code for the cost amount. Currently always `"USD"`.

      default: USD

    - `inference_geo: "global" or "us" or null`

      Inference region of the usage or cost. Null unless `inference_geo` is in `group_by[]`; it can also be null on grouped rows where the region is not set (the rows that `inference_geos[]=not_available` matches).

      - `"global"`

      - `"us"`

    - `list_amount: string`

      List-price amount (pre-discount) in fractional cents.

    - `model: string or null`

      Model that produced the usage or cost, as a model name in the form the `models[]` filter accepts (for example, `claude-opus-5-5`). Null unless `model` is in `group_by[]`; it can also be null on grouped rows whose usage or cost is not attributed to a specific model, such as code execution or some flat fees.

    - `product: string or null`

      Product surface that produced the usage or cost. Null unless `product` is in `group_by[]`; it can also be null on grouped rows whose usage cannot be attributed to a known surface. Values include `chat`, `claude_code`, `cowork`, `office_agent`, `claude_in_chrome`, `claude_design`, `claude-tag`, `chat_cowork_unified`, `claude_meetings`, `science`, and `cc_security_autopatch`. Some unattributed usage is reported as "other".

      `claude-tag` is Claude Tag, the Claude product in Slack.

      `chat_cowork_unified` is Chat and Cowork unified, which brings Cowork's features into claude.ai chat. Chat and Cowork usage by a member who has it turned on is reported under this value instead of `chat` or `cowork`. It is accepted as a filter only where Chat and Cowork unified is available.

      `claude_meetings` is work that Claude Meetings runs for the organization rather than for a user account. Some of that work is reported under `claude_code` instead, including work from before the organization's reports began to show `claude_meetings`. Other Claude Meetings usage, such as Claude using a member's connectors in a meeting, is reported as the member's own usage and not under `claude_meetings`.

      `science` is Claude Science. Use of the Claude Science plugin in chat and Cowork can be reported under `chat`, `cowork`, or `chat_cowork_unified` instead.

      `cc_security_autopatch` is work that Claude Security runs for the organization.

    - `rbac_group_id: string or null`

      RBAC group (team) the usage is attributed to, as a public tagged ID (`rbac_group_...`). The activity resources use the same form for this key, so a team has one ID across resources, and the value can be passed back as an `rbac_group_ids[]` filter. Populated only when `rbac_group_id` is in `group_by[]`. Attribution uses any-membership semantics: a user in several groups contributes their full usage to each of those groups' rows, so the named-group rows overlap and their sum can exceed the organization total. A null value marks the single unassigned row, which covers users in no group on that (UTC) day. For the true organization total, run the same query without `group_by[]`.

    - `requests: number or null`

      Number of API requests in this row's scope. Null when `group_by[]` includes `cost_type` or `token_type` (the count has no per-component attribution; read it from the ungrouped response). For sandbox and code-execution events, this counts execution spans rather than HTTP requests (these rows have `product: null`).

    - `slack_channel_id: string or null`

      Slack channel the usage originated from. Populated only when `slack_channel_id` is in `group_by[]`; null for usage outside Slack, for some Claude Tag usage that has no channel recorded, and for usage recorded before channel attribution was enabled.

    - `speed: "fast" or "standard" or null`

      Inference speed mode of the usage or cost: `fast` or `standard`. Null unless `speed` is in `group_by[]`.

      - `"fast"`

      - `"standard"`

    - `token_type: BetaAnalyticsTokenType or null`

      Token type when `group_by[]=token_type` and `cost_type=tokens`; null otherwise.

      - `"cache_creation.ephemeral_1h_input_tokens"`

      - `"cache_creation.ephemeral_5m_input_tokens"`

      - `"cache_read_input_tokens"`

      - `"output_tokens"`

      - `"uncached_input_tokens"`

  - `starting_at: string`

    Start of the time bucket (inclusive) in RFC 3339 format.

    format: date-time

- `data_refreshed_at: string or null`

  RFC 3339 timestamp of the newest data refresh this request reads, determined when the first page is served. Later pages return the same value unless the first page returned null. Null when no export yet covers any part of the requested range, in which case every bucket's `results` list is empty. Buckets that extend past this timestamp are incomplete; for stable results, set `ending_at` to this value or earlier.

  Data is typically refreshed every 4 hours. As late events arrive and reconciliation runs, values can be revised until about 7 days after the end of the calendar month the usage falls in; for example, values for October 1 can change until about November 7.

  format: date-time

- `has_more: boolean`

  Whether another page is available. When true, pass `next_page` as the `page` parameter to fetch it.

- `next_page: string or null`

  Opaque cursor for the next page, or null when `has_more` is false. Pass it as the `page` parameter, keeping the other parameters unchanged. A cursor can expire after the underlying data refreshes; the request then returns HTTP 410 and pagination must restart from the first page.

- `organization_id: string`

  ID of the Organization.
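
Reading these fields involves some arithmetic: `amount` and `list_amount` are in cents rather than dollars, and values stay open to revision until about 7 days after the month ends. The sketch below assumes both amounts are plain decimal strings (for example `"12345.6"`, an invented value) and that GNU `date` is available. The names `cents_to_usd`, `discount_usd`, and `revisable_until` are hypothetical.

```bash
# Assumptions: decimal-string amounts, GNU date. All function names are hypothetical.

# Converts fractional cents to USD, printed with four decimal places.
cents_to_usd() {
  LC_ALL=C awk -v c="$1" 'BEGIN { printf "%.4f\n", c / 100 }'
}

# Discount in USD: list_amount ($1, pre-discount) minus amount ($2, post-discount).
discount_usd() {
  LC_ALL=C awk -v l="$1" -v a="$2" 'BEGIN { printf "%.4f\n", (l - a) / 100 }'
}

# Approximate last revision day for a usage day given as YYYY-MM-DD:
# the 7th of the following month.
revisable_until() {
  date -u -d "${1%-*}-01 +1 month +6 days" +%Y-%m-%d
}

cents_to_usd 12345.6        # 123.4560
discount_usd 20000 15000.5  # 49.9950
revisable_until 2026-10-01  # 2026-11-07
```

`awk` uses floating-point arithmetic, which is adequate for display; a decimal type is a safer choice when summing many rows for accounting.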

### Example

```bash
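# Without ending_at, the range ends at the earlier of now and starting_at + 31 days.
# With the default bucket_width and limit, the first page holds up to 7 daily buckets.
curl -G https://api.anthropic.com/v1/organizations/analytics/cost_report \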
    -H 'anthropic-version: 2026-10-21' \
    -H "Authorization: Bearer $ANTHROPIC_API_KEY" \
    -d 'starting_at=2026-09-01T00:00:00Z'
```
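
A grouped and filtered request might look like the sketch below, which asks for daily `chat` and `claude_code` cost broken down by model and cost type. It assumes array parameters are sent by repeating the `name[]` key once per value. The wrapper name `cost_by_model` is hypothetical.

```bash
# Hypothetical wrapper: $1 is starting_at, $2 is ending_at (RFC 3339).
# Assumption: array parameters are passed by repeating the key.
# limit=31 lets a full 31-day range fit in one page of daily buckets.
cost_by_model() {
  curl -sS -G https://api.anthropic.com/v1/organizations/analytics/cost_report \
      -H 'anthropic-version: 2026-10-21' \
      -H "Authorization: Bearer $ANTHROPIC_API_KEY" \
      --data-urlencode "starting_at=$1" \
      --data-urlencode "ending_at=$2" \
      -d 'bucket_width=1d' \
      -d 'limit=31' \
      -d 'group_by[]=model' \
      -d 'group_by[]=cost_type' \
      -d 'products[]=chat' \
      -d 'products[]=claude_code'
}

# Usage: cost_by_model 2026-09-01T00:00:00Z 2026-10-01T00:00:00Z
```

The timestamps go through `--data-urlencode` so that an offset such as `+02:00` is percent-encoded instead of having its `+` read as a space. Because the query groups by `cost_type`, `requests` is null on every row.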

#### Response (200)

```json
{
  "data": [
    {
      "ending_at": "2019-12-27T18:11:19.117Z",
      "results": [
        {
          "amount": "amount",
          "claude_tag_category": "dm",
          "claude_tag_user_id": "U0123ABCDEF",
          "context_window": "0-200k",
          "cost_type": "code_execution",
          "currency": "USD",
          "inference_geo": "global",
          "list_amount": "list_amount",
          "model": "claude-opus-5-5",
          "product": "chat",
          "rbac_group_id": "rbac_group_012rppKaSVsmTo6NqRDXQXNF",
          "requests": 0,
          "slack_channel_id": "C0123ABCDEF",
          "speed": "fast",
          "token_type": "cache_creation.ephemeral_1h_input_tokens"
        }
      ],
      "starting_at": "2019-12-27T18:11:19.117Z"
    }
  ],
  "data_refreshed_at": "2019-12-27T18:11:19.117Z",
  "has_more": true,
  "next_page": "next_page",
  "organization_id": "org_013FP9SaFPBg7Kw7fetjn6cF"
}
```
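
When `has_more` is true, the remaining pages are fetched by passing `next_page` back as `page`. This is a minimal pagination sketch, assuming `jq` is installed and the output directory holds no pages from an earlier run. The name `fetch_all_pages`, the file naming scheme, and the limit of 3 restarts are illustrative choices, not part of the API.

```bash
# Hypothetical helper: $1 = starting_at, $2 = ending_at, $3 = output directory.
# Assumptions: jq is installed; at most 3 restarts (an arbitrary cap).
fetch_all_pages() {
  local start="$1" end="$2" dir="$3" cursor='' n=0 restarts=0 file code
  mkdir -p "$dir" || return 1
  while :; do
    n=$((n + 1))
    file="$dir/page-$(printf '%04d' "$n").json"
    # Every request repeats the same parameters; only `page` changes.
    code=$(curl -sS -G https://api.anthropic.com/v1/organizations/analytics/cost_report \
        -H 'anthropic-version: 2026-10-21' \
        -H "Authorization: Bearer $ANTHROPIC_API_KEY" \
        --data-urlencode "starting_at=$start" \
        --data-urlencode "ending_at=$end" \
        ${cursor:+--data-urlencode "page=$cursor"} \
        -o "$file" -w '%{http_code}') || return 1
    if [ "$code" = 410 ]; then
      # The cursor expired: discard saved pages and restart from the first page.
      restarts=$((restarts + 1))
      [ "$restarts" -le 3 ] || return 1
      rm -f "$dir"/page-*.json
      cursor=''
      n=0
      continue
    fi
    if [ "$code" != 200 ]; then
      echo "request failed with HTTP $code" >&2
      return 1
    fi
    # next_page is null on the last page, which yields an empty string here.
    cursor=$(jq -r '.next_page // empty' "$file") || return 1
    [ -n "$cursor" ] || return 0
  done
}

# Usage:
#   fetch_all_pages 2026-09-01T00:00:00Z 2026-10-01T00:00:00Z out
#   jq -s '[.[].data[]]' out/page-*.json
```

Saved pages are discarded on HTTP 410 so that buckets read before and after a data refresh are not mixed in one result.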