---
title: Count tokens in a Message
url: https://platform.claude.com/docs/en/api/beta/messages/count_tokens
---

# Count tokens in a Message

**POST** `/v1/messages/count_tokens`

Count the number of tokens in a Message.

Use the Token Count API to count the tokens in a Message, including tools, images, and documents, without creating the Message.

Learn more about token counting in our [user guide](https://platform.claude.com/docs/en/build-with-claude/token-counting?sdk=http).
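
A minimal sketch of a call to this endpoint over plain HTTP might look like the following. The path and the `messages` shape come from this reference. The base URL, the `x-api-key` header, the `model` body field, and the `input_tokens` response field are assumptions to check against the versioning and authentication docs. The helper names are hypothetical.

```typescript
// Assumption: base URL of the API.
const BASE_URL = "https://api.anthropic.com";

interface InputMessage {
  role: "user" | "assistant";
  content: string;
}

// Hypothetical helper: builds the request without sending it.
function buildCountRequest(apiKey: string, model: string, messages: InputMessage[]) {
  const headers: Record<string, string> = {
    "content-type": "application/json",
    "x-api-key": apiKey, // Assumption: API key authentication header.
    "anthropic-version": "2026-10-21",
  };
  return {
    url: `${BASE_URL}/v1/messages/count_tokens`,
    init: { method: "POST", headers, body: JSON.stringify({ model, messages }) },
  };
}

// Hypothetical helper: sends the request and returns the token count.
async function countTokens(apiKey: string, model: string, messages: InputMessage[]): Promise<number> {
  const { url, init } = buildCountRequest(apiKey, model, messages);
  const response = await fetch(url, init);
  if (!response.ok) {
    throw new Error(`count_tokens failed: ${response.status} ${await response.text()}`);
  }
  // Assumption: the count is returned in an `input_tokens` field.
  const data = (await response.json()) as { input_tokens: number };
  return data.input_tokens;
}
```

Keeping request construction separate from the network call lets you inspect or test the payload without an API key.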

## Headers

- `"anthropic-version": optional string`

  The version of the Claude API you want to use.

  Read more about [versioning and our version history](https://platform.claude.com/docs/en/api/versioning?sdk=http).

- `"anthropic-beta": optional array of AnthropicBeta`

  Optional header to specify the beta version(s) you want to use.

  - `string`

  - `"computer-use-2024-10-22"`

  - `"computer-use-2025-01-24"`

  - `"output-128k-2025-02-19"`

  - `"mcp-client-2025-04-04"`

  - `"mcp-client-2025-11-20"`

  - `"dev-full-thinking-2025-05-14"`

  - `"interleaved-thinking-2025-05-14"`

  - `"code-execution-2025-05-22"`

  - `"context-1m-2025-08-07"`

  - `"context-management-2025-06-27"`

  - `"model-context-window-exceeded-2025-08-26"`

  - `"fast-mode-2026-02-01"`

  - `"output-300k-2026-03-24"`

  - `"user-profiles-2026-03-24"`

  - `"user-profiles-2026-08-18"`

  - `"user-profiles-2026-09-04"`

  - `"advisor-tool-2026-03-01"`

  - `"managed-agents-2026-04-01"`

  - `"dreaming-2026-04-21"`

  - `"thinking-token-count-2026-05-13"`

  - `"server-side-fallback-2026-06-01"`

  - `"server-side-fallback-2026-07-01"`

  - `"fallback-credit-2026-06-01"`

  - `"fallback-credit-2026-07-01"`

  - `"agent-memory-2026-07-22"`

  - `"mid-conversation-tool-changes-2026-07-01"`

  - `"compact-2026-01-12"`

  - `"computer-use-2025-11-24"`

  - `"mcp-tunnels-2026-06-22"`

  - `"structured-outputs-2025-11-13"`

  - `"task-budgets-2026-03-13"`

  - `"thinking-display-updates-2026-08-18"`

  - `"mid-conversation-output-config-2026-07-01"`

  - `"thinking-binding-controls-2026-08-01"`

  - `"mid-conversation-system-clear-at-2026-08-21"`

  - `"compact-2026-09-04"`

  - `"inline-tools-2026-09-15"`

  - `"mcp-client-2026-09-15"`

  - `"ce-plugins-2026-09-01"`

  - `"spend-limit-reads-2026-09-26"`

  - `"telemetry-destinations-2026-08-11"`

  - `"webhooks-2026-10-07"`

  - `"admin-user-sign-out-2026-10-08"`

  - `"message-threads-2026-08-12"`

  - `"analytics-usage-cost-2026-08-24"`

  - `"experimental-claude-tag-2026-10-21"`

  - `"admin-ip-allowlist-2026-10-22"`

  - `"ce-claude-code-managed-settings-2026-10-06"`

  - `"ce-connectors-2026-09-16"`

  - `"ce-project-tags-2026-10-09"`

  - `"efs-2026-10-01"`

  - `"google-managed-data-controls-2026-09-01"`

  - `"mcp-client-2026-11-21"`

  - `"platform-efs-attestation-2026-11-05"`

  - `"resumption-2026-10-08"`

  - `"thinking-display-titles-2026-12-01"`

  - `"user-profiles-billing-2026-10-01"`

- `"anthropic-user-profile-id": optional string`

  The user profile ID to attribute this request to. Use when acting on behalf of a party other than your organization.

- `"anthropic-workspace-id": optional string`

  Optional header to select the Workspace for this request. The value is a Workspace ID (for example, `wrkspc_011CZkZaBF1tNoB5wlCeusgy`).

  Only needed for credentials that can act on more than one Workspace. A credential that belongs to a specific Workspace may omit it; if sent, it must match that Workspace.
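
All four headers are optional, so one way to assemble them is to set only those you have values for. This sketch assumes that multiple betas can be sent as a single comma-separated `anthropic-beta` value. The `HeaderOptions` type and `buildHeaders` helper are hypothetical.

```typescript
// Hypothetical options type: one field per optional header.
interface HeaderOptions {
  version?: string;
  betas?: string[];
  userProfileId?: string;
  workspaceId?: string;
}

// Hypothetical helper: includes a header only when a value is provided.
function buildHeaders(options: HeaderOptions): Record<string, string> {
  const headers: Record<string, string> = {};
  if (options.version) headers["anthropic-version"] = options.version;
  if (options.betas && options.betas.length > 0) {
    // Assumption: an array of betas is serialized as a comma-separated list.
    headers["anthropic-beta"] = options.betas.join(",");
  }
  if (options.userProfileId) headers["anthropic-user-profile-id"] = options.userProfileId;
  if (options.workspaceId) headers["anthropic-workspace-id"] = options.workspaceId;
  return headers;
}

const exampleHeaders = buildHeaders({
  betas: ["context-1m-2025-08-07", "interleaved-thinking-2025-05-14"],
  workspaceId: "wrkspc_011CZkZaBF1tNoB5wlCeusgy",
});
```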

## Body parameters

- `messages: array of BetaMessageParam`

  Input messages.

  Our models are trained to operate on alternating `user` and `assistant` conversational turns. When creating a new `Message`, you specify the prior conversational turns with the `messages` parameter, and the model then generates the next `Message` in the conversation. Consecutive `user` or `assistant` turns in your request are combined into a single turn.

  Each input message must be an object with a `role` and `content`. You can specify a single `user`-role message, or you can include multiple `user` and `assistant` messages.

  If the final message uses the `assistant` role, the response content continues immediately from the content in that message. This technique, called prefill, lets you constrain part of the model's response. On models that don't support prefill, creating a message that ends with a partial `assistant` response returns a 400 error. See [Prefill not supported](https://platform.claude.com/docs/en/api/errors?sdk=http#prefill-not-supported).

  Example with a single `user` message:

  ```json
  [{"role": "user", "content": "Hello, Claude"}]
  ```

  Example with multiple conversational turns:

  ```json
  [
    {"role": "user", "content": "Hello there."},
    {"role": "assistant", "content": "Hi, I'm Claude. How can I help you?"},
    {"role": "user", "content": "Can you explain LLMs in plain English?"},
  ]
  ```

  Example with a partially-filled response from Claude, for models that support prefill:

  ```json
  [
    {"role": "user", "content": "What's the Greek name for Sun? (A) Sol (B) Helios (C) Sun"},
    {"role": "assistant", "content": "The best answer is ("},
  ]
  ```

  Each input message `content` may be either a single `string` or an array of content blocks, where each block has a specific `type`. Using a `string` for `content` is shorthand for an array of one content block of type `"text"`. The following input messages are equivalent:

  ```json
  {"role": "user", "content": "Hello, Claude"}
  ```

  ```json
  {"role": "user", "content": [{"type": "text", "text": "Hello, Claude"}]}
  ```

  See [input examples](https://platform.claude.com/docs/en/build-with-claude/working-with-messages?sdk=http).

  To include a [system prompt](https://platform.claude.com/docs/en/build-with-claude/prompt-engineering/claude-prompting-best-practices?sdk=http#give-claude-a-role), use the top-level `system` parameter.

  There is a limit of 100,000 messages in a single request.
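
  The string shorthand and the message limit can be modeled locally as in this sketch. The `toBlocks` and `normalizeMessages` helpers are hypothetical.

  ```typescript
  type Role = "user" | "assistant";

  interface ContentBlock {
    type: string;
    [key: string]: unknown;
  }

  interface InputMessage {
    role: Role;
    content: string | ContentBlock[];
  }

  interface NormalizedMessage {
    role: Role;
    content: ContentBlock[];
  }

  const MAX_MESSAGES = 100_000;

  // Hypothetical helper: expands the string shorthand into one "text" block.
  function toBlocks(content: string | ContentBlock[]): ContentBlock[] {
    return typeof content === "string" ? [{ type: "text", text: content }] : content;
  }

  // Hypothetical helper: checks the limit and expands the shorthand in every message.
  function normalizeMessages(messages: InputMessage[]): NormalizedMessage[] {
    if (messages.length > MAX_MESSAGES) {
      throw new RangeError(`At most ${MAX_MESSAGES} messages per request`);
    }
    const turns: NormalizedMessage[] = [];
    for (const message of messages) {
      // Copy the array so the caller's input is never mutated.
      turns.push({ role: message.role, content: [...toBlocks(message.content)] });
    }
    return turns;
  }
  ```

  You don't need to normalize messages before sending them, since the API accepts both forms.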

  - `BetaUserMessageParam object`

    - `content: BetaMessageContentParam`

      - `string`

      - `array of BetaContentBlockParam`

        - `BetaTextBlockParam object`

          - `type: "text"`

          - `text: string`

            minLength: 1

          - `cache_control: optional BetaCacheControlEphemeral or null`

            Create a cache control breakpoint at this content block.

            - `type: "ephemeral"`

            - `ttl: optional "5m" or "1h"`

              The time-to-live for the cache control breakpoint.

              This may be one of the following values:

              - `5m`: 5 minutes
              - `1h`: 1 hour

              Defaults to `5m`. See [prompt caching pricing](https://platform.claude.com/docs/en/build-with-claude/prompt-caching?sdk=http) for details.

              - `"5m"`

              - `"1h"`

          - `citations: optional array of BetaTextCitationParam or null`

            - `BetaCitationCharLocationParam object`

              - `type: "char_location"`

              - `cited_text: string`

              - `document_index: number`

                minimum: 0

              - `document_title: string or null`

                minLength: 1, maxLength: 500

              - `end_char_index: number`

              - `start_char_index: number`

                minimum: 0

            - `BetaCitationPageLocationParam object`

              - `type: "page_location"`

              - `cited_text: string`

              - `document_index: number`

                minimum: 0

              - `document_title: string or null`

                minLength: 1, maxLength: 500

              - `end_page_number: number`

              - `start_page_number: number`

                minimum: 1

            - `BetaCitationContentBlockLocationParam object`

              - `type: "content_block_location"`

              - `cited_text: string`

                The full text of the cited block range, concatenated.

                Always equals the contents of `content[start_block_index:end_block_index]` joined together. The text block is the minimal citable unit; this field is never a substring of a single block. Not counted toward output tokens, and not counted toward input tokens when sent back in subsequent turns.

              - `document_index: number`

                minimum: 0

              - `document_title: string or null`

                minLength: 1, maxLength: 500

              - `end_block_index: number`

                Exclusive 0-based end index of the cited block range in the source's `content` array.

                Always greater than `start_block_index`; a single-block citation has `end_block_index = start_block_index + 1`.

              - `start_block_index: number`

                0-based index of the first cited block in the source's `content` array.

                minimum: 0

            - `BetaCitationWebSearchResultLocationParam object`

              - `type: "web_search_result_location"`

              - `cited_text: string`

              - `encrypted_index: string`

              - `title: string or null`

                minLength: 1, maxLength: 512

              - `url: string`

                minLength: 1

            - `BetaCitationSearchResultLocationParam object`

              - `type: "search_result_location"`

              - `cited_text: string`

                The full text of the cited block range, concatenated.

                Always equals the contents of `content[start_block_index:end_block_index]` joined together. The text block is the minimal citable unit; this field is never a substring of a single block. Not counted toward output tokens, and not counted toward input tokens when sent back in subsequent turns.

              - `end_block_index: number`

                Exclusive 0-based end index of the cited block range in the source's `content` array.

                Always greater than `start_block_index`; a single-block citation has `end_block_index = start_block_index + 1`.

              - `search_result_index: number`

                0-based index of the cited search result among all `search_result` content blocks in the request, in the order they appear across messages and tool results.

                Counted separately from `document_index`; server-side web search results are not included in this count.

                minimum: 0

              - `source: string`

              - `start_block_index: number`

                0-based index of the first cited block in the source's `content` array.

                minimum: 0

              - `title: string or null`
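
          The half-open block range used by `content_block_location` and `search_result_location` citations maps directly onto an array slice. This sketch builds a `content_block_location` citation, assuming the cited blocks are joined with no separator. The `citeBlocks` helper is hypothetical.

          ```typescript
          interface TextBlock {
            type: "text";
            text: string;
          }

          // Hypothetical helper: cites blocks in the range [start, end).
          function citeBlocks(
            blocks: TextBlock[],
            documentIndex: number,
            documentTitle: string | null,
            start: number,
            end: number,
          ) {
            // The end index is exclusive and must be greater than the start index.
            if (start < 0 || end <= start || end > blocks.length) {
              throw new RangeError(`Invalid block range ${start}:${end}`);
            }
            return {
              type: "content_block_location",
              // Assumption: whole blocks are joined with no separator.
              cited_text: blocks.slice(start, end).map((block) => block.text).join(""),
              document_index: documentIndex,
              document_title: documentTitle,
              start_block_index: start,
              end_block_index: end,
            };
          }
          ```

          A single-block citation of the block at index 1 uses `citeBlocks(blocks, 0, null, 1, 2)`.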

        - `BetaImageBlockParam object`

          - `type: "image"`

          - `source: BetaBase64ImageSource or BetaURLImageSource or BetaFileImageSource`

            - `BetaBase64ImageSource object`

              - `type: "base64"`

              - `data: string`

                format: byte

              - `media_type: "image/jpeg" or "image/png" or "image/gif" or "image/webp"`

                - `"image/jpeg"`

                - `"image/png"`

                - `"image/gif"`

                - `"image/webp"`

            - `BetaURLImageSource object`

              - `type: "url"`

              - `url: string`

            - `BetaFileImageSource object`

              - `type: "file"`

              - `file_id: string`

          - `cache_control: optional BetaCacheControlEphemeral or null`

            Create a cache control breakpoint at this content block.

          - `transformations: optional BetaImageTransformationsParam or null`

            Configures the transformations the server applies to this image before the model observes it. Each key names a condition under which the server transforms the image, and its value selects the transformation to apply. Omitted keys keep their default behavior, and an empty object is equivalent to omitting the field.

            - `oversized_image: optional "downsize" or "error"`

              What the server does when this image exceeds the model's maximum image size. `"downsize"` (the default) silently scales the image down to fit, which changes the dimensions the model observes. `"error"` instead rejects the request with a 400 error that names the image's dimensions and the largest dimensions that fit, so you can scale the image yourself and it is never scaled down silently.

              - `"downsize"`

              - `"error"`
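
          As a sketch, a base64 image block that opts out of silent downsizing could be built as follows. It assumes the raw bytes are already in memory and that the runtime provides `btoa`. The `imageBlock` helper is hypothetical.

          ```typescript
          type ImageMediaType = "image/jpeg" | "image/png" | "image/gif" | "image/webp";

          // Hypothetical helper: wraps raw bytes in a base64 image block.
          function imageBlock(bytes: Uint8Array, mediaType: ImageMediaType) {
            // btoa expects a string with one character per byte.
            let binary = "";
            for (let i = 0; i < bytes.length; i++) {
              binary += String.fromCharCode(bytes[i]);
            }
            return {
              type: "image",
              source: { type: "base64", media_type: mediaType, data: btoa(binary) },
              // Ask for a 400 error instead of silent downsizing.
              transformations: { oversized_image: "error" },
            };
          }
          ```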

        - `BetaRequestDocumentBlock object`

          - `type: "document"`

          - `source: BetaBase64PDFSource or BetaPlainTextSource or BetaContentBlockSource or 2 more`

            - `BetaBase64PDFSource object`

              - `type: "base64"`

              - `data: string`

                format: byte

              - `media_type: "application/pdf"`

            - `BetaPlainTextSource object`

              - `type: "text"`

              - `data: string`

              - `media_type: "text/plain"`

            - `BetaContentBlockSource object`

              - `type: "content"`

              - `content: string or array of BetaContentBlockSourceContent`

                - `string`

                - `BetaContentBlockSourceContent = array of BetaContentBlockSourceContent`

                  - `BetaTextBlockParam object`

                  - `BetaImageBlockParam object`

            - `BetaURLPDFSource object`

              - `type: "url"`

              - `url: string`

            - `BetaFileDocumentSource object`

              - `type: "file"`

              - `file_id: string`

          - `cache_control: optional BetaCacheControlEphemeral or null`

            Create a cache control breakpoint at this content block.

          - `citations: optional BetaCitationsConfigParam or null`

            - `enabled: optional boolean`

          - `context: optional string or null`

            minLength: 1

          - `title: optional string or null`

            minLength: 1, maxLength: 500
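
          A minimal sketch of a plain-text document block with citations enabled is shown here. It assumes that the `title` limit can be checked with the JavaScript string length. The `textDocument` helper is hypothetical.

          ```typescript
          // Hypothetical helper: builds a plain-text document block.
          function textDocument(data: string, title: string) {
            // Assumption: string length approximates the 1 to 500 limit on `title`.
            if (title.length < 1 || title.length > 500) {
              throw new RangeError("title must be 1 to 500 characters");
            }
            return {
              type: "document",
              source: { type: "text", media_type: "text/plain", data },
              title,
              citations: { enabled: true },
            };
          }
          ```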

        - `BetaSearchResultBlockParam object`

          - `type: "search_result"`

          - `content: array of BetaTextBlockParam`

            - `type: "text"`

            - `text: string`

              minLength: 1

            - `cache_control: optional BetaCacheControlEphemeral or null`

              Create a cache control breakpoint at this content block.

            - `citations: optional array of BetaTextCitationParam or null`

          - `source: string`

          - `title: string`

          - `cache_control: optional BetaCacheControlEphemeral or null`

            Create a cache control breakpoint at this content block.

          - `citations: optional BetaCitationsConfigParam`

        - `BetaThinkingBlockParam object`

          - `type: "thinking"`

          - `signature: string`

            The `signature` value of this thinking block, exactly as returned by the API in a previous response. Used to verify that the block was generated by Claude.

            Thinking blocks must be passed back unmodified and in their original order; a modified block results in a 400 `invalid_request_error`.

          - `thinking: string`

            The `thinking` text of this block as returned by the API.

        - `BetaRedactedThinkingBlockParam object`

          - `type: "redacted_thinking"`

          - `data: string`

            The `data` value of this redacted thinking block, exactly as returned by the API in a previous response. Opaque and encrypted; pass it back unchanged.
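
          One way to keep `thinking` and `redacted_thinking` blocks intact is to replay the previous response's content array as the `assistant` turn without filtering or editing it. This sketch assumes that array is already available. The `continueConversation` helper is hypothetical.

          ```typescript
          interface ContentBlock {
            type: string;
            [key: string]: unknown;
          }

          interface InputMessage {
            role: "user" | "assistant";
            content: string | ContentBlock[];
          }

          // Hypothetical helper: appends the prior response and the next user turn.
          function continueConversation(
            priorTurns: InputMessage[],
            responseContent: ContentBlock[],
            nextUserText: string,
          ): InputMessage[] {
            return [
              ...priorTurns,
              // Same blocks in the same order, so `signature` and `data` stay unchanged.
              { role: "assistant", content: responseContent },
              { role: "user", content: nextUserText },
            ];
          }
          ```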

        - `BetaToolUseBlockParam object`

          - `type: "tool_use"`

          - `id: string`

            pattern: ^[a-zA-Z0-9_-]+$

          - `input: map[unknown]`

          - `name: string`

            minLength: 1, maxLength: 200

          - `cache_control: optional BetaCacheControlEphemeral or null`

            Create a cache control breakpoint at this content block.

          - `caller: optional BetaDirectCaller or BetaServerToolCaller or BetaServerToolCaller20260120`

            - `BetaDirectCaller object`

              Tool invocation directly from the model.

              - `type: "direct"`

            - `BetaServerToolCaller object`

              Tool invocation generated by a server-side tool.

              - `type: "code_execution_20250825"`

              - `tool_id: string`

                pattern: ^srvtoolu_[a-zA-Z0-9_]+$

            - `BetaServerToolCaller20260120 object`

              - `type: "code_execution_20260120"`

              - `tool_id: string`

                pattern: ^srvtoolu_[a-zA-Z0-9_]+$

          - `toolset_name: optional string or null`

            For a toolset member `tool_use`, the toolset family this member belongs to.

            minLength: 1, maxLength: 64, pattern: ^[a-zA-Z0-9_-]+$

        - `BetaToolResultBlockParam object`

          - `type: "tool_result"`

          - `tool_use_id: string`

            pattern: ^[a-zA-Z0-9_-]+$

          - `cache_control: optional BetaCacheControlEphemeral or null`

            Create a cache control breakpoint at this content block.

          - `content: optional string or array of BetaTextBlockParam or BetaImageBlockParam or BetaSearchResultBlockParam or 3 more`

            - `string`

            - `array of BetaTextBlockParam or BetaImageBlockParam or BetaSearchResultBlockParam or 3 more`

              - `BetaTextBlockParam object`

              - `BetaImageBlockParam object`

              - `BetaSearchResultBlockParam object`

              - `BetaRequestDocumentBlock object`

              - `BetaToolReferenceBlockParam object`

                Tool reference block that can be included in `tool_result` content.

                - `type: "tool_reference"`

                - `tool_name: string`

                  minLength: 1, maxLength: 256, pattern: ^[a-zA-Z0-9_-]{1,256}$

                - `cache_control: optional BetaCacheControlEphemeral or null`

                  Create a cache control breakpoint at this content block.

              - `BetaBrowserStateBlockParam object`

                The caller's browser state after a browser toolset member call: the full inventory of open tabs, which tab is active, and any side effects (tabs opened, download state changes) the call produced.

                At most one per `tool_result`, and only on a non-error result answering a browser toolset member `tool_use`. The server renders the model-visible text from it; the model never sees the raw fields.

                - `type: "browser_state"`

                - `tabs: array of BetaBrowserStateTabEntry`

                  All tabs open in the browser after this call — the full inventory, not a delta. May be empty. Whenever non-empty, exactly one entry carries `active: true`.

                  maxItems: 100

                  - `tab_id: string`

                    The caller-assigned identifier for this tab, unique within the inventory.

                    minLength: 1, maxLength: 4096, pattern: ^[^\x00-\x1f\x7f-\x9f\u2028\u2029]*$

                  - `title: string`

                    The title of the page the tab is showing. May be empty.

                    maxLength: 4096, pattern: ^[^\x00-\x1f\x7f-\x9f\u2028\u2029]*$

                  - `url: string`

                    The URL of the page the tab is showing. May be empty.

                    maxLength: 4096, pattern: ^[^\x00-\x1f\x7f-\x9f\u2028\u2029]*$

                  - `active: optional boolean`

                    Whether this tab is the active tab after this call. Whenever `tabs` is non-empty, exactly one entry is marked `active: true`.

                - `cache_control: optional BetaCacheControlEphemeral or null`

                  Create a cache control breakpoint at this content block.

                - `state_changes: optional array of BetaBrowserStateChange or null`

                  Tabs opened and download state changes during this call. "Nothing to report" is expressed by omitting the field, never by an empty list.

                  minItems: 1, maxItems: 200

                  - `BetaBrowserStateChangeTabOpened object`

                    A tab that this call opened and that is still open when the call ends. This is the creation delta of the `tabs` inventory, not an event log.

                    Carries only the `tab_id`; the tab's `title` and `url` live on its `tabs` entry, which must include the same `tab_id`. A tab opened during a failed call gets no deferred `tab_opened`; it simply appears in the next result's `tabs` inventory.

                    - `type: "tab_opened"`

                    - `tab_id: string`

                      The `tab_id` of the opened tab, present in `tabs`.

                      minLength: 1, maxLength: 4096, pattern: ^[^\x00-\x1f\x7f-\x9f\u2028\u2029]*$

                  - `BetaBrowserStateChangeDownloadStarted object`

                    A file download that started during this call.

                    - `type: "download_started"`

                    - `download_id: string`

                      The caller-assigned identifier for this download, stable across the state changes reporting it.

                      minLength: 1, maxLength: 4096, pattern: ^[^\x00-\x1f\x7f-\x9f\u2028\u2029]*$

                    - `url: string`

                      The final post-redirect URL the download was served from.

                      maxLength: 4096, pattern: ^[^\x00-\x1f\x7f-\x9f\u2028\u2029]*$

                  - `BetaBrowserStateChangeDownloadCompleted object`

                    A file download that finished during this call, reported with the same `download_id` as its `download_started`. If the download finished during the call that started it, there is no prior `download_started`, because each result carries at most one state change per `download_id`.

                    - `type: "download_completed"`

                    - `download_id: string`

                      The caller-assigned identifier for this download, stable across the state changes reporting it.

                      minLength: 1, maxLength: 4096, pattern: ^[^\x00-\x1f\x7f-\x9f\u2028\u2029]*$

                    - `url: string`

                      The final post-redirect URL the download was served from.

                      maxLength: 4096, pattern: ^[^\x00-\x1f\x7f-\x9f\u2028\u2029]*$

                    - `path: optional string or null`

                      Where the executor saved the file, on the executor's filesystem. Only included when another tool in the same environment can read the file at that path.

                      maxLength: 4096, pattern: ^[^\x00-\x1f\x7f-\x9f\u2028\u2029]*$

                    - `size_bytes: optional number or null`

                      The completed download's size, in bytes.

                      minimum: 0

                  - `BetaBrowserStateChangeDownloadFailed object`

                    A file download that failed — or was cancelled — during this call.

                    - `type: "download_failed"`

                    - `download_id: string`

                      The caller-assigned identifier for this download, stable across the state changes reporting it.

                      minLength: 1, maxLength: 4096, pattern: ^[^\x00-\x1f\x7f-\x9f\u2028\u2029]*$

                    - `url: string`

                      The final post-redirect URL the download was served from.

                      maxLength: 4096, pattern: ^[^\x00-\x1f\x7f-\x9f\u2028\u2029]*$

                    - `error: optional string or null`

                      The failure or cancellation detail, when known.

                      maxLength: 4096, pattern: ^[^\x00-\x1f\x7f-\x9f\u2028\u2029]*$
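
                The cross-field rules for `browser_state` can be checked on the client before sending. This sketch covers the inventory and state-change rules only and skips the per-string length and pattern checks. The `browserStateErrors` helper and the simplified types are hypothetical, and the server's own validation may differ.

                ```typescript
                // Hypothetical, simplified types: only the fields these checks need.
                interface TabEntry {
                  tab_id: string;
                  title: string;
                  url: string;
                  active?: boolean;
                }

                interface StateChange {
                  type: string;
                  tab_id?: string;
                  download_id?: string;
                }

                interface BrowserState {
                  type: "browser_state";
                  tabs: TabEntry[];
                  state_changes?: StateChange[] | null;
                }

                // Hypothetical helper: returns one message per broken rule.
                function browserStateErrors(state: BrowserState): string[] {
                  const errors: string[] = [];
                  const tabIds = new Set(state.tabs.map((tab) => tab.tab_id));
                  if (state.tabs.length > 100) errors.push("more than 100 tabs");
                  if (tabIds.size !== state.tabs.length) errors.push("duplicate tab_id");
                  const activeCount = state.tabs.filter((tab) => tab.active === true).length;
                  if (state.tabs.length > 0 && activeCount !== 1) {
                    errors.push("exactly one tab must be active");
                  }

                  const changes = state.state_changes;
                  if (changes == null) return errors; // Nothing to report.
                  if (changes.length < 1 || changes.length > 200) {
                    errors.push("state_changes must have 1 to 200 entries");
                  }
                  const downloadIds = new Set<string>();
                  for (const change of changes) {
                    if (change.type === "tab_opened" && !tabIds.has(change.tab_id ?? "")) {
                      errors.push("tab_opened must reference a tab in tabs");
                    }
                    if (change.download_id !== undefined) {
                      if (downloadIds.has(change.download_id)) errors.push("duplicate download_id");
                      downloadIds.add(change.download_id);
                    }
                  }
                  return errors;
                }
                ```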

          - `is_error: optional boolean`

          - `status: optional "running" or "completed" or "failed"`

            The state of the tool call after this result.

            - `running`: keeps the call open, so that later `user` messages can send more results for it. Works only for a call to a custom tool that the request defines, and only when the model made that call directly, not from code execution. The request must then declare the `wait_20261101` tool.
            - `completed`: ends the call.
            - `failed`: ends the call and means the same as `is_error: true`.

            `status` and `is_error` cannot be sent together. Without `status`, the call ends as `failed` if `is_error` is true, and as `completed` otherwise.

            - `"running"`

            - `"completed"`

            - `"failed"`

          - `toolset_name: optional string or null`

            For a toolset member `tool_result`, the toolset family of the paired `tool_use`.

            minLength: 1, maxLength: 64, pattern: ^[a-zA-Z0-9_-]+$
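
          The interaction between `status` and `is_error` can be summarized as a small resolution function. This sketch assumes that "sent together" means both fields are present, whatever their values, and it does not check the extra conditions on `running`. The `effectiveStatus` helper is hypothetical.

          ```typescript
          type ToolCallStatus = "running" | "completed" | "failed";

          interface ToolResultFields {
            status?: ToolCallStatus;
            is_error?: boolean;
          }

          // Hypothetical helper: returns the state of the call after this result.
          function effectiveStatus(result: ToolResultFields): ToolCallStatus {
            // Assumption: presence of both fields is invalid regardless of values.
            if (result.status !== undefined && result.is_error !== undefined) {
              throw new Error("status and is_error cannot be sent together");
            }
            if (result.status !== undefined) return result.status;
            // Without status, is_error decides how the call ends.
            return result.is_error === true ? "failed" : "completed";
          }
          ```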

        - `BetaServerToolUseBlockParam object`

          - `type: "server_tool_use"`

          - `id: string`

            pattern: ^srvtoolu_[a-zA-Z0-9_]+$

          - `input: map[unknown]`

          - `name: "advisor" or "web_search" or "web_fetch" or 5 more`

            - `"advisor"`

            - `"web_search"`

            - `"web_fetch"`

            - `"code_execution"`

            - `"bash_code_execution"`

            - `"text_editor_code_execution"`

            - `"tool_search_tool_regex"`

            - `"tool_search_tool_bm25"`

          - `cache_control: optional BetaCacheControlEphemeral or null`

            Create a cache control breakpoint at this content block.

          - `caller: optional BetaDirectCaller or BetaServerToolCaller or BetaServerToolCaller20260120`

            - `BetaDirectCaller object`

              Tool invocation directly from the model.

            - `BetaServerToolCaller object`

              Tool invocation generated by a server-side tool.

            - `BetaServerToolCaller20260120 object`

        - `BetaWebSearchToolResultBlockParam object`

          - `type: "web_search_tool_result"`

          - `content: BetaWebSearchToolResultBlockParamContent`

            - `ResultBlock = array of BetaWebSearchResultBlockParam`

              - `type: "web_search_result"`

              - `encrypted_content: string`

              - `title: string`

              - `url: string`

              - `page_age: optional string or null`

            - `BetaWebSearchToolRequestErrorObject object`

              - `type: "web_search_tool_result_error"`

              - `error_code: BetaWebSearchToolResultErrorCode`

                - `"invalid_tool_input"`

                - `"unavailable"`

                - `"max_uses_exceeded"`

                - `"too_many_requests"`

                - `"query_too_long"`

                - `"request_too_large"`

          - `tool_use_id: string`

            pattern: ^srvtoolu_[a-zA-Z0-9_]+$

          - `cache_control: optional BetaCacheControlEphemeral or null`

            Create a cache control breakpoint at this content block.

          - `caller: optional BetaDirectCaller or BetaServerToolCaller or BetaServerToolCaller20260120`

            - `BetaDirectCaller object`

              Tool invocation directly from the model.

            - `BetaServerToolCaller object`

              Tool invocation generated by a server-side tool.

            - `BetaServerToolCaller20260120 object`

        - `BetaWebFetchToolResultBlockParam object`

          - `type: "web_fetch_tool_result"`

          - `content: BetaWebFetchToolResultErrorBlockParam or BetaWebFetchBlockParam`

            - `BetaWebFetchToolResultErrorBlockParam object`

              - `type: "web_fetch_tool_result_error"`

              - `error_code: BetaWebFetchToolResultErrorCode`

                - `"invalid_tool_input"`

                - `"url_too_long"`

                - `"url_not_allowed"`

                - `"url_not_in_prior_context"`

                - `"url_not_accessible"`

                - `"unsupported_content_type"`

                - `"too_many_requests"`

                - `"max_uses_exceeded"`

                - `"unavailable"`

                - `"content_too_large"`

            - `BetaWebFetchBlockParam object`

              - `type: "web_fetch_result"`

              - `content: BetaRequestDocumentBlock`

              - `url: string`

                The URL of the fetched content.

              - `retrieved_at: optional string or null`

                ISO 8601 timestamp of when the content was retrieved.

          - `tool_use_id: string`

            pattern: ^srvtoolu_[a-zA-Z0-9_]+$

          - `cache_control: optional BetaCacheControlEphemeral or null`

            Create a cache control breakpoint at this content block.

          - `caller: optional BetaDirectCaller or BetaServerToolCaller or BetaServerToolCaller20260120`

            - `BetaDirectCaller object`

              Tool invocation directly from the model.

            - `BetaServerToolCaller object`

              Tool invocation generated by a server-side tool.

            - `BetaServerToolCaller20260120 object`

        - `BetaAdvisorToolResultBlockParam object`

          - `type: "advisor_tool_result"`

          - `content: BetaAdvisorToolResultErrorParam or BetaAdvisorResultBlockParam or BetaAdvisorRedactedResultBlockParam`

            - `BetaAdvisorToolResultErrorParam object`

              - `type: "advisor_tool_result_error"`

              - `error_code: "max_uses_exceeded" or "prompt_too_long" or "too_many_requests" or 4 more`

                - `"max_uses_exceeded"`

                - `"prompt_too_long"`

                - `"too_many_requests"`

                - `"overloaded"`

                - `"unavailable"`

                - `"execution_time_exceeded"`

                - `"model_not_found"`

            - `BetaAdvisorResultBlockParam object`

              - `type: "advisor_result"`

              - `text: string`

              - `stop_reason: optional string or null`

            - `BetaAdvisorRedactedResultBlockParam object`

              - `type: "advisor_redacted_result"`

              - `encrypted_content: string`

                Opaque blob produced by a prior response; must be round-tripped verbatim.

              - `stop_reason: optional string or null`

          - `tool_use_id: string`

            pattern: ^srvtoolu_[a-zA-Z0-9_]+$

          - `cache_control: optional BetaCacheControlEphemeral or null`

            Create a cache control breakpoint at this content block.

        - `BetaCodeExecutionToolResultBlockParam object`

          - `type: "code_execution_tool_result"`

          - `content: BetaCodeExecutionToolResultBlockParamContent`

            - `BetaCodeExecutionToolResultErrorParam object`

              - `type: "code_execution_tool_result_error"`

              - `error_code: BetaCodeExecutionToolResultErrorCode`

                - `"invalid_tool_input"`

                - `"unavailable"`

                - `"too_many_requests"`

                - `"execution_time_exceeded"`

            - `BetaCodeExecutionResultBlockParam object`

              - `type: "code_execution_result"`

              - `content: array of BetaCodeExecutionOutputBlockParam`

                - `type: "code_execution_output"`

                - `file_id: string`

              - `return_code: number`

              - `stderr: string`

              - `stdout: string`

            - `BetaEncryptedCodeExecutionResultBlockParam object`

              The output and exit code of Python code that Claude ran with the code execution tool, with standard output in encrypted form, sent back in a later request.

              - `type: "encrypted_code_execution_result"`

              - `content: array of BetaCodeExecutionOutputBlockParam`

                - `type: "code_execution_output"`

                - `file_id: string`

              - `encrypted_stdout: string`

              - `return_code: number`

              - `stderr: string`

          - `tool_use_id: string`

            pattern: ^srvtoolu_[a-zA-Z0-9_]+$

          - `cache_control: optional BetaCacheControlEphemeral or null`

            Create a cache control breakpoint at this content block.
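
          The three `content` variants are distinguished by `type`. A minimal sketch of branching on them might look like this; field names come from the schema, while the type aliases and the `summarizeCodeResult` helper are hypothetical.

          ```typescript
          // Hypothetical aliases that mirror the schema fields.
          type OutputFile = { type: "code_execution_output"; file_id: string };

          type CodeExecutionContent =
            | { type: "code_execution_tool_result_error"; error_code: string }
            | {
                type: "code_execution_result";
                content: OutputFile[];
                return_code: number;
                stderr: string;
                stdout: string;
              }
            | {
                type: "encrypted_code_execution_result";
                content: OutputFile[];
                return_code: number;
                stderr: string;
                encrypted_stdout: string;
              };

          // Hypothetical helper: narrow on `type` and return a one-line summary.
          function summarizeCodeResult(c: CodeExecutionContent): string {
            switch (c.type) {
              case "code_execution_tool_result_error":
                return `error: ${c.error_code}`;
              case "code_execution_result":
                return `exit ${c.return_code}: ${c.stdout}`;
              case "encrypted_code_execution_result":
                // This variant has no plain `stdout` field to display.
                return `exit ${c.return_code}: stdout encrypted`;
            }
          }
          ```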

        - `BetaBashCodeExecutionToolResultBlockParam object`

          - `type: "bash_code_execution_tool_result"`

          - `content: BetaBashCodeExecutionToolResultErrorParam or BetaBashCodeExecutionResultBlockParam`

            - `BetaBashCodeExecutionToolResultErrorParam object`

              - `type: "bash_code_execution_tool_result_error"`

              - `error_code: "invalid_tool_input" or "unavailable" or "too_many_requests" or 2 more`

                - `"invalid_tool_input"`

                - `"unavailable"`

                - `"too_many_requests"`

                - `"execution_time_exceeded"`

                - `"output_file_too_large"`

            - `BetaBashCodeExecutionResultBlockParam object`

              - `type: "bash_code_execution_result"`

              - `content: array of BetaBashCodeExecutionOutputBlockParam`

                - `type: "bash_code_execution_output"`

                - `file_id: string`

              - `return_code: number`

              - `stderr: string`

              - `stdout: string`

          - `tool_use_id: string`

            pattern: ^srvtoolu_[a-zA-Z0-9_]+$

          - `cache_control: optional BetaCacheControlEphemeral or null`

            Create a cache control breakpoint at this content block.
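
          As a rough illustration, the sketch checks `tool_use_id` against the documented pattern and collects the output file IDs from a bash result. The IDs are placeholders, and the type alias and `outputFileIds` helper are hypothetical.

          ```typescript
          // Pattern copied from the `tool_use_id` constraint.
          const SERVER_TOOL_USE_ID = /^srvtoolu_[a-zA-Z0-9_]+$/;

          // Hypothetical alias that mirrors the schema fields.
          type BashToolResult = {
            type: "bash_code_execution_tool_result";
            tool_use_id: string;
            content:
              | { type: "bash_code_execution_tool_result_error"; error_code: string }
              | {
                  type: "bash_code_execution_result";
                  content: { type: "bash_code_execution_output"; file_id: string }[];
                  return_code: number;
                  stderr: string;
                  stdout: string;
                };
          };

          // Hypothetical helper: the error variant carries no files, so it yields [].
          function outputFileIds(block: BashToolResult): string[] {
            if (!SERVER_TOOL_USE_ID.test(block.tool_use_id)) {
              throw new Error(`invalid tool_use_id: ${block.tool_use_id}`);
            }
            if (block.content.type === "bash_code_execution_tool_result_error") {
              return [];
            }
            return block.content.content.map((output) => output.file_id);
          }

          // Placeholder IDs; real values come from an earlier response.
          const bashBlock: BashToolResult = {
            type: "bash_code_execution_tool_result",
            tool_use_id: "srvtoolu_example1",
            content: {
              type: "bash_code_execution_result",
              content: [{ type: "bash_code_execution_output", file_id: "file_example" }],
              return_code: 0,
              stderr: "",
              stdout: "done\n",
            },
          };
          ```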

        - `BetaTextEditorCodeExecutionToolResultBlockParam object`

          - `type: "text_editor_code_execution_tool_result"`

          - `content: BetaTextEditorCodeExecutionToolResultErrorParam or BetaTextEditorCodeExecutionViewResultBlockParam or BetaTextEditorCodeExecutionCreateResultBlockParam or BetaTextEditorCodeExecutionStrReplaceResultBlockParam`

            - `BetaTextEditorCodeExecutionToolResultErrorParam object`

              - `type: "text_editor_code_execution_tool_result_error"`

              - `error_code: "invalid_tool_input" or "unavailable" or "too_many_requests" or 2 more`

                - `"invalid_tool_input"`

                - `"unavailable"`

                - `"too_many_requests"`

                - `"execution_time_exceeded"`

                - `"file_not_found"`

              - `error_message: optional string or null`

            - `BetaTextEditorCodeExecutionViewResultBlockParam object`

              - `type: "text_editor_code_execution_view_result"`

              - `content: string`

              - `file_type: "text" or "image" or "pdf"`

                - `"text"`

                - `"image"`

                - `"pdf"`

              - `num_lines: optional number or null`

              - `start_line: optional number or null`

              - `total_lines: optional number or null`

            - `BetaTextEditorCodeExecutionCreateResultBlockParam object`

              - `type: "text_editor_code_execution_create_result"`

              - `is_file_update: boolean`

            - `BetaTextEditorCodeExecutionStrReplaceResultBlockParam object`

              - `type: "text_editor_code_execution_str_replace_result"`

              - `lines: optional array of string or null`

              - `new_lines: optional number or null`

              - `new_start: optional number or null`

              - `old_lines: optional number or null`

              - `old_start: optional number or null`

          - `tool_use_id: string`

            pattern: ^srvtoolu_[a-zA-Z0-9_]+$

          - `cache_control: optional BetaCacheControlEphemeral or null`

            Create a cache control breakpoint at this content block.
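
          One way to handle the four `content` variants is sketched here with a subset of their fields. The `describeEditorResult` helper is hypothetical, and reading `is_file_update: true` as "an existing file was overwritten" is an assumption based on the field name.

          ```typescript
          // Hypothetical alias covering a subset of each variant's fields.
          type EditorResult =
            | {
                type: "text_editor_code_execution_tool_result_error";
                error_code: string;
                error_message?: string | null;
              }
            | {
                type: "text_editor_code_execution_view_result";
                content: string;
                file_type: "text" | "image" | "pdf";
              }
            | { type: "text_editor_code_execution_create_result"; is_file_update: boolean }
            | { type: "text_editor_code_execution_str_replace_result"; lines?: string[] | null };

          // Hypothetical helper: optional fields may be absent or null, so `??` supplies fallbacks.
          function describeEditorResult(r: EditorResult): string {
            switch (r.type) {
              case "text_editor_code_execution_tool_result_error":
                return r.error_message ?? r.error_code;
              case "text_editor_code_execution_view_result":
                return `viewed ${r.file_type} file`;
              case "text_editor_code_execution_create_result":
                // Assumption: true means an existing file was overwritten.
                return r.is_file_update ? "updated existing file" : "created new file";
              case "text_editor_code_execution_str_replace_result":
                return `replaced text (${(r.lines ?? []).length} lines returned)`;
            }
          }
          ```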

        - `BetaToolSearchToolResultBlockParam object`

          - `type: "tool_search_tool_result"`

          - `content: BetaToolSearchToolResultErrorParam or BetaToolSearchToolSearchResultBlockParam`

            - `BetaToolSearchToolResultErrorParam object`

              - `type: "tool_search_tool_result_error"`

              - `error_code: "invalid_tool_input" or "unavailable" or "too_many_requests" or "execution_time_exceeded"`

                - `"invalid_tool_input"`

                - `"unavailable"`

                - `"too_many_requests"`

                - `"execution_time_exceeded"`

              - `error_message: optional string or null`

            - `BetaToolSearchToolSearchResultBlockParam object`

              - `type: "tool_search_tool_search_result"`

              - `tool_references: array of BetaToolReferenceBlockParam`

                - `type: "tool_reference"`

                - `tool_name: string`

                  minLength: 1, maxLength: 256, pattern: ^[a-zA-Z0-9_-]{1,256}$

                - `cache_control: optional BetaCacheControlEphemeral or null`

                  Create a cache control breakpoint at this content block.

          - `tool_use_id: string`

            pattern: ^srvtoolu_[a-zA-Z0-9_]+$

          - `cache_control: optional BetaCacheControlEphemeral or null`

            Create a cache control breakpoint at this content block.
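
          A small sketch of reading the tool names out of a search result, assuming an error should be treated as "no tools found". The type alias, the `referencedTools` helper, and the sample names are hypothetical.

          ```typescript
          // Hypothetical alias that mirrors the two `content` variants.
          type ToolSearchContent =
            | { type: "tool_search_tool_result_error"; error_code: string; error_message?: string | null }
            | {
                type: "tool_search_tool_search_result";
                tool_references: { type: "tool_reference"; tool_name: string }[];
              };

          // Hypothetical helper. Assumption: an error result is treated as an empty list.
          function referencedTools(content: ToolSearchContent): string[] {
            if (content.type === "tool_search_tool_result_error") {
              return [];
            }
            return content.tool_references.map((ref) => ref.tool_name);
          }

          // Sample content with made-up tool names.
          const searchContent: ToolSearchContent = {
            type: "tool_search_tool_search_result",
            tool_references: [
              { type: "tool_reference", tool_name: "get_weather" },
              { type: "tool_reference", tool_name: "get_forecast" },
            ],
          };
          ```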

        - `BetaMCPToolUseBlockParam object`

          - `type: "mcp_tool_use"`

          - `id: string`

            pattern: ^[a-zA-Z0-9_-]+$

          - `input: map[unknown]`

          - `name: string`

          - `server_name: string`

            The name of the MCP server.

          - `cache_control: optional BetaCacheControlEphemeral or null`

            Create a cache control breakpoint at this content block.

        - `BetaRequestMCPToolResultBlockParam object`

          - `type: "mcp_tool_result"`

          - `tool_use_id: string`

            pattern: ^[a-zA-Z0-9_-]+$

          - `cache_control: optional BetaCacheControlEphemeral or null`

            Create a cache control breakpoint at this content block.

          - `content: optional string or array of BetaMCPToolResultContentParam`

            - `string`

            - `BetaMCPToolResultBlockParamContent = array of BetaMCPToolResultContentParam`

              - `BetaTextBlockParam object`

              - `BetaMCPToolResultImageBlockParam object`

                An image from an MCP tool's result, sent back from an earlier response.

                - `type: "image"`

                - `source: BetaBase64ImageSource`

                  The image's media type and base64 data.

                  - `BetaBase64ImageSource object`

                - `transformations: optional BetaImageTransformationsParam or null`

                  Configures the transformations the server applies to this image before the model observes it.

          - `is_error: optional boolean`
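
          The sketch pairs an `mcp_tool_use` block with its `mcp_tool_result`, assuming the result's `tool_use_id` refers to the `id` of the call. The ID, server name, tool name, and `findMcpResult` helper are hypothetical.

          ```typescript
          // Hypothetical aliases covering a subset of the schema fields.
          type McpToolUse = {
            type: "mcp_tool_use";
            id: string;
            name: string;
            server_name: string;
            input: Record<string, unknown>;
          };

          type McpToolResult = {
            type: "mcp_tool_result";
            tool_use_id: string;
            content?: string | { type: "text"; text: string }[];
            is_error?: boolean;
          };

          // Assumption: a result points at its call through tool_use_id === id.
          function findMcpResult(call: McpToolUse, results: McpToolResult[]): McpToolResult | undefined {
            return results.filter((r) => r.tool_use_id === call.id)[0];
          }

          // Placeholder values; real blocks come from an earlier response.
          const mcpCall: McpToolUse = {
            type: "mcp_tool_use",
            id: "call_example",
            name: "search",
            server_name: "example-server",
            input: { query: "token counting" },
          };

          const mcpResults: McpToolResult[] = [
            { type: "mcp_tool_result", tool_use_id: "call_example", content: "3 matches", is_error: false },
          ];
          ```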

        - `BetaContainerUploadBlockParam object`

          A content block that represents a file to upload to the container.
          Files uploaded via this block are available in the container's input directory.

          - `type: "container_upload"`

          - `file_id: string`

          - `cache_control: optional BetaCacheControlEphemeral or null`

            Create a cache control breakpoint at this content block.
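
          A minimal sketch of a user message that carries this block next to a text prompt. The file ID is a placeholder for a previously uploaded file, and the `userTurnWithFiles` helper is hypothetical.

          ```typescript
          // Hypothetical alias for the two block types used here.
          type UserBlock =
            | { type: "text"; text: string }
            | { type: "container_upload"; file_id: string };

          // Hypothetical helper: one text block, then one upload block per file ID.
          function userTurnWithFiles(text: string, fileIds: string[]) {
            const content: UserBlock[] = [{ type: "text", text }];
            fileIds.forEach((id) => content.push({ type: "container_upload", file_id: id }));
            return { role: "user" as const, content };
          }

          // "file_example" is a placeholder ID.
          const uploadTurn = userTurnWithFiles("Summarize this CSV.", ["file_example"]);
          ```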

        - `BetaCompactionBlockParam object`

          A compaction block containing a summary of previous context.

          Round-trip these blocks from responses to subsequent requests
          to maintain context across compaction boundaries.

          When `content` is `null`, the block represents a failed compaction, and the
          server treats it as a no-op. An empty string is not allowed for `content`.
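
          These rules could be applied on the client roughly as follows. The helpers are hypothetical.

          ```typescript
          // Hypothetical alias that mirrors this block's fields as a response returns them.
          type CompactionBlock = {
            type: "compaction";
            content: string | null;
            encrypted_content: string | null;
            signature?: string | null;
            tool_changes?: unknown[] | null;
          };

          // Hypothetical helper.
          function compactionState(block: CompactionBlock): "summary" | "failed" {
            if (block.content === "") {
              throw new Error("compaction content must not be an empty string");
            }
            return block.content === null ? "failed" : "summary";
          }

          // Hypothetical helper: reuse the response's blocks as-is, so opaque fields
          // such as `signature` and `encrypted_content` are sent back verbatim.
          function toAssistantTurn<T>(responseBlocks: T[]) {
            return { role: "assistant" as const, content: responseBlocks };
          }
          ```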

          - `type: "compaction"`

          - `cache_control: optional BetaCacheControlEphemeral or null`

            Create a cache control breakpoint at this content block.

          - `content: optional string or null`

            Summary of previously compacted content, or `null` if compaction failed.

          - `encrypted_content: optional string or null`

            Opaque metadata from a prior compaction, to be round-tripped verbatim.

          - `signature: optional string or null`

            The block's signature as returned, to be sent back verbatim.

          - `tool_changes: optional array of BetaRequestToolAdditionBlock or BetaRequestToolRemovalBlock or null`

            The tool changes for the compacted range, as the server returned them on this block: the `tool_addition` and `tool_removal` entries that turn the request's `tools` into the tool set in effect at the end of the range. Send them back unchanged with the block.

            - `BetaRequestToolAdditionBlock object`

              Mid-conversation directive to make a tool available.

              `tool` is a reference to a tool (or MCP toolset) declared in the
              request's `tools`. Under the `inline-tools-2026-09-15` beta it may
              instead be a reference to a tool defined earlier in `messages`, or a
              `tool_definition` object that carries an inline tool definition in
              `definition` (the same object a `tools` entry holds). An `mcp_toolset`
              definition also requires `mcp-client-2026-09-15` or a later MCP beta. The tool is
              offered to the model from this point in the conversation onward.
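
              As a sketch, the four accepted forms of `tool` might be built like this. The tool and server names, the type alias, and the `addTool` helper are hypothetical.

              ```typescript
              // Hypothetical alias for the four forms of `tool`.
              type ToolTarget =
                | { type: "tool_reference"; name: string }
                | { type: "mcp_tool_reference"; server_name: string; name: string }
                | { type: "mcp_toolset_reference"; server_name: string }
                | { type: "tool_definition"; definition: Record<string, unknown> };

              // Hypothetical helper: wrap a target in a `tool_addition` block.
              function addTool(tool: ToolTarget) {
                return { type: "tool_addition" as const, tool };
              }

              // All names here are made up.
              const additions = [
                addTool({ type: "tool_reference", name: "get_weather" }),
                addTool({ type: "mcp_tool_reference", server_name: "example-server", name: "search" }),
                addTool({ type: "mcp_toolset_reference", server_name: "example-server" }),
                // Inline definitions need the inline-tools-2026-09-15 beta.
                addTool({
                  type: "tool_definition",
                  definition: { name: "get_time", input_schema: { type: "object" } },
                }),
              ];
              ```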

              - `type: "tool_addition"`

              - `tool: BetaToolChangeToolReference or BetaToolChangeMCPToolReference or BetaToolChangeMCPToolsetReference or BetaToolChangeToolDefinitionParam`

                - `BetaToolChangeToolReference object`

                  Reference to a single tool, by the name the model uses to call it: a
                  tool declared in `tools` or defined by an earlier `tool_addition`
                  block. Does not accept the composed `{server}_{name}` form the server
                  assigns to MCP-resolved tools; use `mcp_tool_reference` or
                  `mcp_toolset_reference` for those.

                  - `type: "tool_reference"`

                  - `name: string`

                    pattern: ^[a-zA-Z0-9_-]{1,128}$

                - `BetaToolChangeMCPToolReference object`

                  Reference to a single MCP tool by its server and remote name: the
                  same `server_name`/`name` pair that `mcp_tool_use` carries.

                  - `type: "mcp_tool_reference"`

                  - `name: string`

                  - `server_name: string`

                - `BetaToolChangeMCPToolsetReference object`

                  Reference to every tool in the named MCP server's toolset.

                  - `type: "mcp_toolset_reference"`

                  - `server_name: string`

                - `BetaToolChangeToolDefinitionParam object`

                  A tool defined by value: `definition` is a `tools` entry of any kind
                  that `tools` accepts, including an MCP toolset. An `mcp_toolset` given here
                  also requires `mcp-client-2026-09-15` or a later MCP beta.

                  - `type: "tool_definition"`

                  - `definition: BetaToolUnion`

                    - `BetaTool object`

                      - `type: optional "custom" or null`

                      - `input_schema: object`

                        [JSON schema](https://json-schema.org/draft/2020-12) for this tool's input.

                        This defines the shape of the `input` that your tool accepts and that the model will produce.

                        - `type: "object"`

                        - `properties: optional map[unknown] or null`

                        - `required: optional array of string or null`

                      - `name: string`

                        Name of the tool.

                        The model calls the tool by this name, which also appears in `tool_use` blocks.

                        minLength: 1, maxLength: 128, pattern: ^[a-zA-Z0-9_-]{1,128}$

                      - `allowed_callers: optional array of "direct" or "code_execution_20250825" or "code_execution_20260120" or "code_execution_20260521"`

                        - `"direct"`

                        - `"code_execution_20250825"`

                        - `"code_execution_20260120"`

                        - `"code_execution_20260521"`

                      - `cache_control: optional BetaCacheControlEphemeral or null`

                        Create a cache control breakpoint at this content block.

                      - `defer_loading: optional boolean`

                        If `true`, the tool is not included in the initial system prompt. It is loaded only when tool search returns it via a `tool_reference`.

                      - `description: optional string`

                        Description of what this tool does.

                        Tool descriptions should be as detailed as possible. The more information that the model has about what the tool is and how to use it, the better it will perform. You can use natural language descriptions to reinforce important aspects of the tool input JSON schema.

                      - `eager_input_streaming: optional boolean or null`

                        Enable eager input streaming for this tool. When `true`, tool input parameters are streamed incrementally as they are generated, and types are inferred on the fly instead of buffering the full JSON output first. When `false`, streaming is disabled for this tool even if the `fine-grained-tool-streaming` beta is active. When `null` (the default), the behavior is determined by the beta headers.

                      - `input_examples: optional array of map[unknown]`

                      - `strict: optional boolean`

                        When `true`, guarantees schema validation on tool names and inputs.
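
                      A minimal sketch of a custom tool definition with two simple client-side checks: the `name` pattern, and the presence of required keys in each example input. The `get_weather` tool and the `missingRequired` helper are hypothetical, and the key check is not full JSON Schema validation.

                      ```typescript
                      // Pattern copied from the `name` constraint.
                      const TOOL_NAME = /^[a-zA-Z0-9_-]{1,128}$/;

                      // Hypothetical tool definition.
                      const weatherTool = {
                        type: "custom" as const,
                        name: "get_weather",
                        description: "Get the current weather for a city. Use when the user asks about conditions in a specific place.",
                        input_schema: {
                          type: "object" as const,
                          properties: {
                            city: { type: "string", description: "City name, such as Paris" },
                          },
                          required: ["city"],
                        },
                        input_examples: [{ city: "Paris" }],
                      };

                      // Hypothetical helper: list required keys that an input lacks.
                      function missingRequired(required: string[], input: Record<string, unknown>): string[] {
                        return required.filter((key) => !(key in input));
                      }

                      const toolLooksValid =
                        TOOL_NAME.test(weatherTool.name) &&
                        weatherTool.input_examples.every(
                          (example) => missingRequired(weatherTool.input_schema.required, example).length === 0,
                        );
                      ```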

                    - `BetaToolBash20241022 object`

                      - `type: "bash_20241022"`

                      - `name: "bash"`

                        Name of the tool.

                        The model calls the tool by this name, which also appears in `tool_use` blocks.

                      - `allowed_callers: optional array of "direct" or "code_execution_20250825" or "code_execution_20260120" or "code_execution_20260521"`

                        - `"direct"`

                        - `"code_execution_20250825"`

                        - `"code_execution_20260120"`

                        - `"code_execution_20260521"`

                      - `cache_control: optional BetaCacheControlEphemeral or null`

                        Create a cache control breakpoint at this content block.

                      - `defer_loading: optional boolean`

                        If `true`, the tool is not included in the initial system prompt. It is loaded only when tool search returns it via a `tool_reference`.

                      - `input_examples: optional array of map[unknown]`

                      - `strict: optional boolean`

                        When `true`, guarantees schema validation on tool names and inputs.

                    - `BetaToolBash20250124 object`

                      - `type: "bash_20250124"`

                      - `name: "bash"`

                        Name of the tool.

                        The model calls the tool by this name, which also appears in `tool_use` blocks.

                      - `allowed_callers: optional array of "direct" or "code_execution_20250825" or "code_execution_20260120" or "code_execution_20260521"`

                        - `"direct"`

                        - `"code_execution_20250825"`

                        - `"code_execution_20260120"`

                        - `"code_execution_20260521"`

                      - `cache_control: optional BetaCacheControlEphemeral or null`

                        Create a cache control breakpoint at this content block.

                      - `defer_loading: optional boolean`

                        If `true`, the tool is not included in the initial system prompt. It is loaded only when tool search returns it via a `tool_reference`.

                      - `input_examples: optional array of map[unknown]`

                      - `strict: optional boolean`

                        When `true`, guarantees schema validation on tool names and inputs.

                    - `BetaCodeExecutionTool20250522 object`

                      - `type: "code_execution_20250522"`

                      - `name: "code_execution"`

                        Name of the tool.

                        The model calls the tool by this name, which also appears in `tool_use` blocks.

                      - `allowed_callers: optional array of "direct" or "code_execution_20250825" or "code_execution_20260120" or "code_execution_20260521"`

                        - `"direct"`

                        - `"code_execution_20250825"`

                        - `"code_execution_20260120"`

                        - `"code_execution_20260521"`

                      - `cache_control: optional BetaCacheControlEphemeral or null`

                        Create a cache control breakpoint at this content block.

                      - `defer_loading: optional boolean`

                        If `true`, the tool is not included in the initial system prompt. It is loaded only when tool search returns it via a `tool_reference`.

                      - `strict: optional boolean`

                        When `true`, guarantees schema validation on tool names and inputs.

                    - `BetaCodeExecutionTool20250825 object`

                      - `type: "code_execution_20250825"`

                      - `name: "code_execution"`

                        Name of the tool.

                        The model calls the tool by this name, which also appears in `tool_use` blocks.

                      - `allowed_callers: optional array of "direct" or "code_execution_20250825" or "code_execution_20260120" or "code_execution_20260521"`

                        - `"direct"`

                        - `"code_execution_20250825"`

                        - `"code_execution_20260120"`

                        - `"code_execution_20260521"`

                      - `cache_control: optional BetaCacheControlEphemeral or null`

                        Create a cache control breakpoint at this content block.

                      - `defer_loading: optional boolean`

                        If `true`, the tool is not included in the initial system prompt. It is loaded only when tool search returns it via a `tool_reference`.

                      - `strict: optional boolean`

                        When `true`, guarantees schema validation on tool names and inputs.

                    - `BetaCodeExecutionTool20260120 object`

                      A `tools` entry for the code execution tool, version `code_execution_20260120`. It adds REPL state persistence to version `code_execution_20250825`.

                      REPL state persistence applies with programmatic tool calling. With it, the Python interpreter state, such as variable bindings, persists across requests that reuse the container.

                      See the [code execution tool guide](https://platform.claude.com/docs/en/agents-and-tools/tool-use/code-execution-tool?sdk=http#tool-versions) to learn what each tool version adds.

                      - `type: "code_execution_20260120"`

                      - `name: "code_execution"`

                        Name of the tool.

                        The model calls the tool by this name, which also appears in `tool_use` blocks.

                      - `allowed_callers: optional array of "direct" or "code_execution_20250825" or "code_execution_20260120" or "code_execution_20260521"`

                        - `"direct"`

                        - `"code_execution_20250825"`

                        - `"code_execution_20260120"`

                        - `"code_execution_20260521"`

                      - `cache_control: optional BetaCacheControlEphemeral or null`

                        Create a cache control breakpoint at this content block.

                      - `defer_loading: optional boolean`

                        If `true`, the tool is not included in the initial system prompt. It is loaded only when tool search returns it via a `tool_reference`.

                      - `strict: optional boolean`

                        When `true`, guarantees schema validation on tool names and inputs.
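
                      For programmatic tool calling, a `tools` array might pair this entry with a custom tool, assuming that listing the version in the custom tool's `allowed_callers` is what lets executed code call it. The `query_sales` tool and the `callableFrom` helper are hypothetical.

                      ```typescript
                      // Hypothetical alias covering only the fields used here.
                      type ToolEntry = {
                        name: string;
                        type?: string;
                        allowed_callers?: string[];
                        input_schema?: Record<string, unknown>;
                      };

                      const toolEntries: ToolEntry[] = [
                        { type: "code_execution_20260120", name: "code_execution" },
                        {
                          // Made-up custom tool. Assumption: this caller value exposes it to executed code.
                          name: "query_sales",
                          input_schema: { type: "object", properties: { region: { type: "string" } } },
                          allowed_callers: ["code_execution_20260120"],
                        },
                      ];

                      // Hypothetical helper: names of tools that explicitly list the given caller.
                      function callableFrom(caller: string, entries: ToolEntry[]): string[] {
                        return entries
                          .filter((entry) => (entry.allowed_callers ?? []).indexOf(caller) !== -1)
                          .map((entry) => entry.name);
                      }
                      ```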

                    - `BetaCodeExecutionTool20260521 object`

                      Code execution tool with REPL state persistence.

                      - `type: "code_execution_20260521"`

                      - `name: "code_execution"`

                        Name of the tool.

                        The model calls the tool by this name, which also appears in `tool_use` blocks.

                      - `allowed_callers: optional array of "direct" or "code_execution_20250825" or "code_execution_20260120" or "code_execution_20260521"`

                        - `"direct"`

                        - `"code_execution_20250825"`

                        - `"code_execution_20260120"`

                        - `"code_execution_20260521"`

                      - `cache_control: optional BetaCacheControlEphemeral or null`

                        Create a cache control breakpoint at this content block.

                      - `defer_loading: optional boolean`

                        If `true`, the tool is not included in the initial system prompt. It is loaded only when tool search returns it via a `tool_reference`.

                      - `strict: optional boolean`

                        When `true`, guarantees schema validation on tool names and inputs.

                    - `BetaBrowserToolset20260801 object`

                      The browser toolset: a single `tools[]` entry, with no `name`,
                      that declares the browser tool family. The model is served the
                      family's tool, and any members disabled via `configs` are removed
                      from its schema.

                      - `type: "browser_toolset_20260801"`

                      - `cache_control: optional BetaCacheControlEphemeral or null`

                        Create a cache control breakpoint at this content block.

                      - `configs: optional BetaBrowserToolsetConfigs or null`

                        Sparse per-member overrides, keyed by member name. Omitting the field, `null`, and `{}` are equivalent; a member's defaults apply wherever its key is absent.
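
                        A rough sketch of how sparse overrides could resolve, including the rule that `defer_loading` must match across enabled members. The `servedMembers` helper is hypothetical, and the per-member defaults are in the toolset's documentation.

                        ```typescript
                        type MemberConfig = { defer_loading?: boolean; enabled?: boolean };
                        type MemberDefaults = { defer_loading: boolean; enabled: boolean };

                        // Hypothetical helper: return the names of members left in the served schema.
                        function servedMembers(
                          defaults: Record<string, MemberDefaults>,
                          configs?: Record<string, MemberConfig> | null,
                        ): string[] {
                          const overrides: Record<string, MemberConfig> = configs ?? {};
                          const active = Object.keys(defaults)
                            .map((member) => ({
                              member,
                              // A member's defaults apply wherever its key is absent.
                              enabled: overrides[member]?.enabled ?? defaults[member].enabled,
                              defer: overrides[member]?.defer_loading ?? defaults[member].defer_loading,
                            }))
                            .filter((m) => m.enabled);
                          if (active.some((m) => m.defer !== active[0].defer)) {
                            throw new Error("defer_loading must match on every enabled member");
                          }
                          return active.map((m) => m.member);
                        }
                        ```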

                        - `type: optional BetaBrowserTypeConfig or null`

                          `type`'s config overrides.

                          - `defer_loading: optional boolean or null`

                            Defer loading for this member. Must resolve to the same value on every enabled member of the toolset.

                          - `enabled: optional boolean or null`

                            Whether this member is offered to the model. The default varies by member; see the toolset's documentation. A member whose `enabled` resolves to `false` is withheld from the served schema.

                        - `close_tab: optional BetaBrowserCloseTabConfig or null`

                          `close_tab`'s config overrides.

                          - `defer_loading: optional boolean or null`

                            Defer loading for this member. Must resolve to the same value on every enabled member of the toolset.

                          - `enabled: optional boolean or null`

                            Whether this member is offered to the model. The default varies by member; see the toolset's documentation. A member whose `enabled` resolves to `false` is withheld from the served schema.

                        - `double_click: optional BetaBrowserDoubleClickConfig or null`

                          `double_click`'s config overrides.

                          - `defer_loading: optional boolean or null`

                            Defer loading for this member. Must resolve to the same value on every enabled member of the toolset.

                          - `enabled: optional boolean or null`

                            Whether this member is offered to the model. The default varies by member; see the toolset's documentation. A member whose `enabled` resolves to `false` is withheld from the served schema.

                        - `file_upload: optional BetaBrowserFileUploadConfig or null`

                          `file_upload`'s config overrides.

                          - `defer_loading: optional boolean or null`

                            Defer loading for this member. Must resolve to the same value on every enabled member of the toolset.

                          - `enabled: optional boolean or null`

                            Whether this member is offered to the model. The default varies by member; see the toolset's documentation. A member whose `enabled` resolves to `false` is withheld from the served schema.

                        - `find: optional BetaBrowserFindConfig or null`

                          `find`'s config overrides.

                          - `defer_loading: optional boolean or null`

                            Defer loading for this member. Must resolve to the same value on every enabled member of the toolset.

                          - `enabled: optional boolean or null`

                            Whether this member is offered to the model. The default varies by member; see the toolset's documentation. A member whose `enabled` resolves to `false` is withheld from the served schema.

                        - `form_input: optional BetaBrowserFormInputConfig or null`

                          `form_input`'s config overrides.

                          - `defer_loading: optional boolean or null`

                            Defer loading for this member. Must resolve to the same value on every enabled member of the toolset.

                          - `enabled: optional boolean or null`

                            Whether this member is offered to the model. The default varies by member; see the toolset's documentation. A member whose `enabled` resolves to `false` is withheld from the served schema.

                        - `get_page_text: optional BetaBrowserGetPageTextConfig or null`

                          `get_page_text`'s config overrides.

                          - `defer_loading: optional boolean or null`

                            Defer loading for this member. Must resolve to the same value on every enabled member of the toolset.

                          - `enabled: optional boolean or null`

                            Whether this member is offered to the model. The default varies by member; see the toolset's documentation. A member whose `enabled` resolves to `false` is withheld from the served schema.

                        - `hold_key: optional BetaBrowserHoldKeyConfig or null`

                          `hold_key`'s config overrides.

                          - `defer_loading: optional boolean or null`

                            Defer loading for this member. Must resolve to the same value on every enabled member of the toolset.

                          - `enabled: optional boolean or null`

                            Whether this member is offered to the model. The default varies by member; see the toolset's documentation. A member whose `enabled` resolves to `false` is withheld from the served schema.

                        - `hover: optional BetaBrowserHoverConfig or null`

                          `hover`'s config overrides.

                          - `defer_loading: optional boolean or null`

                            Defer loading for this member. Must resolve to the same value on every enabled member of the toolset.

                          - `enabled: optional boolean or null`

                            Whether this member is offered to the model. The default varies by member; see the toolset's documentation. A member whose `enabled` resolves to `false` is withheld from the served schema.

                        - `javascript_exec: optional BetaBrowserJavaScriptExecConfig or null`

                          `javascript_exec`'s config overrides.

                          - `defer_loading: optional boolean or null`

                            Defer loading for this member. Must resolve to the same value on every enabled member of the toolset.

                          - `enabled: optional boolean or null`

                            Whether this member is offered to the model. The default varies by member; see the toolset's documentation. A member whose `enabled` resolves to `false` is withheld from the served schema.

                        - `key: optional BetaBrowserKeyConfig or null`

                          `key`'s config overrides.

                          - `defer_loading: optional boolean or null`

                            Defer loading for this member. Must resolve to the same value on every enabled member of the toolset.

                          - `enabled: optional boolean or null`

                            Whether this member is offered to the model. The default varies by member; see the toolset's documentation. A member whose `enabled` resolves to `false` is withheld from the served schema.

                        - `left_click: optional BetaBrowserLeftClickConfig or null`

                          `left_click`'s config overrides.

                          - `defer_loading: optional boolean or null`

                            Defer loading for this member. Must resolve to the same value on every enabled member of the toolset.

                          - `enabled: optional boolean or null`

                            Whether this member is offered to the model. The default varies by member; see the toolset's documentation. A member whose `enabled` resolves to `false` is withheld from the served schema.

                        - `left_click_drag: optional BetaBrowserLeftClickDragConfig or null`

                          `left_click_drag`'s config overrides.

                          - `defer_loading: optional boolean or null`

                            Defer loading for this member. Must resolve to the same value on every enabled member of the toolset.

                          - `enabled: optional boolean or null`

                            Whether this member is offered to the model. The default varies by member; see the toolset's documentation. A member whose `enabled` resolves to `false` is withheld from the served schema.

                        - `left_mouse_down: optional BetaBrowserLeftMouseDownConfig or null`

                          `left_mouse_down`'s config overrides.

                          - `defer_loading: optional boolean or null`

                            Defer loading for this member. Must resolve to the same value on every enabled member of the toolset.

                          - `enabled: optional boolean or null`

                            Whether this member is offered to the model. The default varies by member; see the toolset's documentation. A member whose `enabled` resolves to `false` is withheld from the served schema.

                        - `left_mouse_up: optional BetaBrowserLeftMouseUpConfig or null`

                          `left_mouse_up`'s config overrides.

                          - `defer_loading: optional boolean or null`

                            Defer loading for this member. Must resolve to the same value on every enabled member of the toolset.

                          - `enabled: optional boolean or null`

                            Whether this member is offered to the model. The default varies by member; see the toolset's documentation. A member whose `enabled` resolves to `false` is withheld from the served schema.

                        - `list_tabs: optional BetaBrowserListTabsConfig or null`

                          `list_tabs`'s config overrides.

                          - `defer_loading: optional boolean or null`

                            Defer loading for this member. Must resolve to the same value on every enabled member of the toolset.

                          - `enabled: optional boolean or null`

                            Whether this member is offered to the model. The default is set per member, as described in the toolset's documentation. A member whose `enabled` resolves to `false` is withheld from the served schema.

                        - `middle_click: optional BetaBrowserMiddleClickConfig or null`

                          `middle_click`'s config overrides.

                          - `defer_loading: optional boolean or null`

                            Defer loading for this member. Must resolve to the same value on every enabled member of the toolset.

                          - `enabled: optional boolean or null`

                            Whether this member is offered to the model. The default is set per member, as described in the toolset's documentation. A member whose `enabled` resolves to `false` is withheld from the served schema.

                        - `mouse_move: optional BetaBrowserMouseMoveConfig or null`

                          `mouse_move`'s config overrides.

                          - `defer_loading: optional boolean or null`

                            Defer loading for this member. Must resolve to the same value on every enabled member of the toolset.

                          - `enabled: optional boolean or null`

                            Whether this member is offered to the model. The default is set per member, as described in the toolset's documentation. A member whose `enabled` resolves to `false` is withheld from the served schema.

                        - `navigate: optional BetaBrowserNavigateConfig or null`

                          `navigate`'s config overrides.

                          - `defer_loading: optional boolean or null`

                            Defer loading for this member. Must resolve to the same value on every enabled member of the toolset.

                          - `enabled: optional boolean or null`

                            Whether this member is offered to the model. The default is set per member, as described in the toolset's documentation. A member whose `enabled` resolves to `false` is withheld from the served schema.

                        - `new_tab: optional BetaBrowserNewTabConfig or null`

                          `new_tab`'s config overrides.

                          - `defer_loading: optional boolean or null`

                            Defer loading for this member. Must resolve to the same value on every enabled member of the toolset.

                          - `enabled: optional boolean or null`

                            Whether this member is offered to the model. The default is set per member, as described in the toolset's documentation. A member whose `enabled` resolves to `false` is withheld from the served schema.

                        - `read_console: optional BetaBrowserReadConsoleConfig or null`

                          `read_console`'s config overrides.

                          - `defer_loading: optional boolean or null`

                            Defer loading for this member. Must resolve to the same value on every enabled member of the toolset.

                          - `enabled: optional boolean or null`

                            Whether this member is offered to the model. The default is set per member, as described in the toolset's documentation. A member whose `enabled` resolves to `false` is withheld from the served schema.

                        - `read_network: optional BetaBrowserReadNetworkConfig or null`

                          `read_network`'s config overrides.

                          - `defer_loading: optional boolean or null`

                            Defer loading for this member. Must resolve to the same value on every enabled member of the toolset.

                          - `enabled: optional boolean or null`

                            Whether this member is offered to the model. The default is set per member, as described in the toolset's documentation. A member whose `enabled` resolves to `false` is withheld from the served schema.

                        - `read_page: optional BetaBrowserReadPageConfig or null`

                          `read_page`'s config overrides.

                          - `defer_loading: optional boolean or null`

                            Defer loading for this member. Must resolve to the same value on every enabled member of the toolset.

                          - `enabled: optional boolean or null`

                            Whether this member is offered to the model. The default is set per member, as described in the toolset's documentation. A member whose `enabled` resolves to `false` is withheld from the served schema.

                        - `right_click: optional BetaBrowserRightClickConfig or null`

                          `right_click`'s config overrides.

                          - `defer_loading: optional boolean or null`

                            Defer loading for this member. Must resolve to the same value on every enabled member of the toolset.

                          - `enabled: optional boolean or null`

                            Whether this member is offered to the model. The default is set per member, as described in the toolset's documentation. A member whose `enabled` resolves to `false` is withheld from the served schema.

                        - `screenshot: optional BetaBrowserScreenshotConfig or null`

                          `screenshot`'s config overrides.

                          - `defer_loading: optional boolean or null`

                            Defer loading for this member. Must resolve to the same value on every enabled member of the toolset.

                          - `enabled: optional boolean or null`

                            Whether this member is offered to the model. The default is set per member, as described in the toolset's documentation. A member whose `enabled` resolves to `false` is withheld from the served schema.

                        - `scroll: optional BetaBrowserScrollConfig or null`

                          `scroll`'s config overrides.

                          - `defer_loading: optional boolean or null`

                            Defer loading for this member. Must resolve to the same value on every enabled member of the toolset.

                          - `enabled: optional boolean or null`

                            Whether this member is offered to the model. The default is set per member, as described in the toolset's documentation. A member whose `enabled` resolves to `false` is withheld from the served schema.

                        - `scroll_to: optional BetaBrowserScrollToConfig or null`

                          `scroll_to`'s config overrides.

                          - `defer_loading: optional boolean or null`

                            Defer loading for this member. Must resolve to the same value on every enabled member of the toolset.

                          - `enabled: optional boolean or null`

                            Whether this member is offered to the model. The default is set per member, as described in the toolset's documentation. A member whose `enabled` resolves to `false` is withheld from the served schema.

                        - `switch_tab: optional BetaBrowserSwitchTabConfig or null`

                          `switch_tab`'s config overrides.

                          - `defer_loading: optional boolean or null`

                            Defer loading for this member. Must resolve to the same value on every enabled member of the toolset.

                          - `enabled: optional boolean or null`

                            Whether this member is offered to the model. The default is set per member, as described in the toolset's documentation. A member whose `enabled` resolves to `false` is withheld from the served schema.

                        - `triple_click: optional BetaBrowserTripleClickConfig or null`

                          `triple_click`'s config overrides.

                          - `defer_loading: optional boolean or null`

                            Defer loading for this member. Must resolve to the same value on every enabled member of the toolset.

                          - `enabled: optional boolean or null`

                            Whether this member is offered to the model. The default is set per member, as described in the toolset's documentation. A member whose `enabled` resolves to `false` is withheld from the served schema.

                        - `wait: optional BetaBrowserWaitConfig or null`

                          `wait`'s config overrides.

                          - `defer_loading: optional boolean or null`

                            Defer loading for this member. Must resolve to the same value on every enabled member of the toolset.

                          - `enabled: optional boolean or null`

                            Whether this member is offered to the model. The default is set per member, as described in the toolset's documentation. A member whose `enabled` resolves to `false` is withheld from the served schema.

                        - `zoom: optional BetaBrowserZoomConfig or null`

                          `zoom`'s config overrides.

                          - `defer_loading: optional boolean or null`

                            Defer loading for this member. Must resolve to the same value on every enabled member of the toolset.

                          - `enabled: optional boolean or null`

                            Whether this member is offered to the model. The default is set per member, as described in the toolset's documentation. A member whose `enabled` resolves to `false` is withheld from the served schema.

                    - `BetaToolComputerUse20241022 object`

                      - `type: "computer_20241022"`

                      - `display_height_px: number`

                        The height of the display in pixels.

                        minimum: 1

                      - `display_width_px: number`

                        The width of the display in pixels.

                        minimum: 1

                      - `name: "computer"`

                        Name of the tool.

                        This is how the tool will be called by the model and in `tool_use` blocks.

                      - `allowed_callers: optional array of "direct" or "code_execution_20250825" or "code_execution_20260120" or "code_execution_20260521"`

                        - `"direct"`

                        - `"code_execution_20250825"`

                        - `"code_execution_20260120"`

                        - `"code_execution_20260521"`

                      - `cache_control: optional BetaCacheControlEphemeral or null`

                        Create a cache control breakpoint at this content block.

                      - `defer_loading: optional boolean`

                        If true, the tool is not included in the initial system prompt. It is loaded only when tool search returns it via a `tool_reference`.

                      - `display_number: optional number or null`

                        The X11 display number (e.g. 0, 1) for the display.

                        minimum: 0

                      - `input_examples: optional array of map[unknown]`

                      - `strict: optional boolean`

                        When true, guarantees schema validation on tool names and inputs.

                    - `BetaMemoryTool20250818 object`

                      - `type: "memory_20250818"`

                      - `name: "memory"`

                        Name of the tool.

                        This is how the tool will be called by the model and in `tool_use` blocks.

                      - `allowed_callers: optional array of "direct" or "code_execution_20250825" or "code_execution_20260120" or "code_execution_20260521"`

                        - `"direct"`

                        - `"code_execution_20250825"`

                        - `"code_execution_20260120"`

                        - `"code_execution_20260521"`

                      - `cache_control: optional BetaCacheControlEphemeral or null`

                        Create a cache control breakpoint at this content block.

                      - `defer_loading: optional boolean`

                        If true, the tool is not included in the initial system prompt. It is loaded only when tool search returns it via a `tool_reference`.

                      - `input_examples: optional array of map[unknown]`

                      - `strict: optional boolean`

                        When true, guarantees schema validation on tool names and inputs.
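
                      As a minimal sketch, a memory tool definition needs only `type` and `name`; the optional fields adjust how it is loaded and called. The variable names are hypothetical, and the deferred variant assumes the same request also provides tool search so that the tool can be returned via a `tool_reference`.

                      ```typescript
                      // Smallest definition: only the two required fields.
                      const memoryTool = { type: "memory_20250818", name: "memory" };

                      // Hypothetical deferred variant. Assumption: tool search is also
                      // available in the request, since a deferred tool is loaded only through it.
                      const deferredMemoryTool = {
                        ...memoryTool,
                        defer_loading: true, // kept out of the initial system prompt
                        allowed_callers: ["direct"], // one of the listed caller values
                      };
                      ```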

                    - `BetaToolComputerUse20250124 object`

                      - `type: "computer_20250124"`

                      - `display_height_px: number`

                        The height of the display in pixels.

                        minimum: 1

                      - `display_width_px: number`

                        The width of the display in pixels.

                        minimum: 1

                      - `name: "computer"`

                        Name of the tool.

                        This is how the tool will be called by the model and in `tool_use` blocks.

                      - `allowed_callers: optional array of "direct" or "code_execution_20250825" or "code_execution_20260120" or "code_execution_20260521"`

                        - `"direct"`

                        - `"code_execution_20250825"`

                        - `"code_execution_20260120"`

                        - `"code_execution_20260521"`

                      - `cache_control: optional BetaCacheControlEphemeral or null`

                        Create a cache control breakpoint at this content block.

                      - `defer_loading: optional boolean`

                        If true, the tool is not included in the initial system prompt. It is loaded only when tool search returns it via a `tool_reference`.

                      - `display_number: optional number or null`

                        The X11 display number (e.g. 0, 1) for the display.

                        minimum: 0

                      - `input_examples: optional array of map[unknown]`

                      - `strict: optional boolean`

                        When true, guarantees schema validation on tool names and inputs.

                    - `BetaToolTextEditor20241022 object`

                      - `type: "text_editor_20241022"`

                      - `name: "str_replace_editor"`

                        Name of the tool.

                        This is how the tool will be called by the model and in `tool_use` blocks.

                      - `allowed_callers: optional array of "direct" or "code_execution_20250825" or "code_execution_20260120" or "code_execution_20260521"`

                        - `"direct"`

                        - `"code_execution_20250825"`

                        - `"code_execution_20260120"`

                        - `"code_execution_20260521"`

                      - `cache_control: optional BetaCacheControlEphemeral or null`

                        Create a cache control breakpoint at this content block.

                      - `defer_loading: optional boolean`

                        If true, the tool is not included in the initial system prompt. It is loaded only when tool search returns it via a `tool_reference`.

                      - `input_examples: optional array of map[unknown]`

                      - `strict: optional boolean`

                        When true, guarantees schema validation on tool names and inputs.

                    - `BetaToolComputerUse20251124 object`

                      - `type: "computer_20251124"`

                      - `display_height_px: number`

                        The height of the display in pixels.

                        minimum: 1

                      - `display_width_px: number`

                        The width of the display in pixels.

                        minimum: 1

                      - `name: "computer"`

                        Name of the tool.

                        This is how the tool will be called by the model and in `tool_use` blocks.

                      - `allowed_callers: optional array of "direct" or "code_execution_20250825" or "code_execution_20260120" or "code_execution_20260521"`

                        - `"direct"`

                        - `"code_execution_20250825"`

                        - `"code_execution_20260120"`

                        - `"code_execution_20260521"`

                      - `cache_control: optional BetaCacheControlEphemeral or null`

                        Create a cache control breakpoint at this content block.

                      - `defer_loading: optional boolean`

                        If true, the tool is not included in the initial system prompt. It is loaded only when tool search returns it via a `tool_reference`.

                      - `display_number: optional number or null`

                        The X11 display number (e.g. 0, 1) for the display.

                        minimum: 0

                      - `enable_zoom: optional boolean`

                        Whether to enable an action to take a zoomed-in screenshot of the screen.

                      - `input_examples: optional array of map[unknown]`

                      - `strict: optional boolean`

                        When true, guarantees schema validation on tool names and inputs.
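
                      The three single-tool computer versions share their required fields, and only `computer_20251124` lists `enable_zoom`. One way to build such a definition is sketched here; the `computerTool` helper, its types, and the 1280x800 display size are hypothetical.

                      ```typescript
                      type ComputerVersion = "computer_20241022" | "computer_20250124" | "computer_20251124";

                      // Hypothetical type covering the required fields plus `enable_zoom`.
                      interface ComputerTool {
                        type: ComputerVersion;
                        name: "computer";
                        display_width_px: number;
                        display_height_px: number;
                        enable_zoom?: boolean;
                      }

                      // Hypothetical helper that applies the documented minimums.
                      function computerTool(
                        type: ComputerVersion,
                        width: number,
                        height: number,
                        zoom = false,
                      ): ComputerTool {
                        if (width < 1 || height < 1) {
                          throw new RangeError("display dimensions must be at least 1 pixel");
                        }
                        const tool: ComputerTool = {
                          type,
                          name: "computer",
                          display_width_px: width,
                          display_height_px: height,
                        };
                        if (zoom) {
                          // Only the 20251124 version lists this field.
                          if (type !== "computer_20251124") {
                            throw new Error(`${type} does not list enable_zoom`);
                          }
                          tool.enable_zoom = true;
                        }
                        return tool;
                      }

                      // Example display size (placeholder values).
                      const zoomableComputer = computerTool("computer_20251124", 1280, 800, true);
                      ```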

                    - `BetaComputerToolset20260801 object`

                      The computer toolset: a single `tools[]` entry (carrying no
                      `name`) that declares the computer tool family. The model is
                      served the family's tool, and any member disabled via `configs`
                      is removed from that tool's schema. Every member, including zoom,
                      is enabled by default. The single-tool options `display_number`
                      and `enable_zoom` are not fields of a toolset entry, which carries
                      only `type`, `configs`, and `cache_control`; zoom is controlled
                      via `configs.zoom.enabled`.

                      - `type: "computer_toolset_20260801"`

                      - `cache_control: optional BetaCacheControlEphemeral or null`

                        Create a cache control breakpoint at this content block.

                      - `configs: optional BetaComputerToolsetConfigs or null`

                        Sparse per-member overrides, keyed by member name. Absent, `null`, and `{}` are equivalent; a member's defaults apply wherever its key is absent.

                        - `type: optional BetaComputerTypeConfig or null`

                          `type`'s config overrides.

                          - `defer_loading: optional boolean or null`

                            Defer loading for this member. Must resolve to the same value on every enabled member of the toolset.

                          - `enabled: optional boolean or null`

                            Whether this member is offered to the model. The default is set per member, as described in the toolset's documentation. A member whose `enabled` resolves to `false` is withheld from the served schema.

                        - `cursor_position: optional BetaComputerCursorPositionConfig or null`

                          `cursor_position`'s config overrides.

                          - `defer_loading: optional boolean or null`

                            Defer loading for this member. Must resolve to the same value on every enabled member of the toolset.

                          - `enabled: optional boolean or null`

                            Whether this member is offered to the model. The default is set per member, as described in the toolset's documentation. A member whose `enabled` resolves to `false` is withheld from the served schema.

                        - `double_click: optional BetaComputerDoubleClickConfig or null`

                          `double_click`'s config overrides.

                          - `defer_loading: optional boolean or null`

                            Defer loading for this member. Must resolve to the same value on every enabled member of the toolset.

                          - `enabled: optional boolean or null`

                            Whether this member is offered to the model. The default is set per member, as described in the toolset's documentation. A member whose `enabled` resolves to `false` is withheld from the served schema.

                        - `hold_key: optional BetaComputerHoldKeyConfig or null`

                          `hold_key`'s config overrides.

                          - `defer_loading: optional boolean or null`

                            Defer loading for this member. Must resolve to the same value on every enabled member of the toolset.

                          - `enabled: optional boolean or null`

                            Whether this member is offered to the model. The default is set per member, as described in the toolset's documentation. A member whose `enabled` resolves to `false` is withheld from the served schema.

                        - `key: optional BetaComputerKeyConfig or null`

                          `key`'s config overrides.

                          - `defer_loading: optional boolean or null`

                            Defer loading for this member. Must resolve to the same value on every enabled member of the toolset.

                          - `enabled: optional boolean or null`

                            Whether this member is offered to the model. The default is set per member, as described in the toolset's documentation. A member whose `enabled` resolves to `false` is withheld from the served schema.

                        - `left_click: optional BetaComputerLeftClickConfig or null`

                          `left_click`'s config overrides.

                          - `defer_loading: optional boolean or null`

                            Defer loading for this member. Must resolve to the same value on every enabled member of the toolset.

                          - `enabled: optional boolean or null`

                            Whether this member is offered to the model. The default is set per member, as described in the toolset's documentation. A member whose `enabled` resolves to `false` is withheld from the served schema.

                        - `left_click_drag: optional BetaComputerLeftClickDragConfig or null`

                          `left_click_drag`'s config overrides.

                          - `defer_loading: optional boolean or null`

                            Defer loading for this member. Must resolve to the same value on every enabled member of the toolset.

                          - `enabled: optional boolean or null`

                            Whether this member is offered to the model. The default is set per member, as described in the toolset's documentation. A member whose `enabled` resolves to `false` is withheld from the served schema.

                        - `left_mouse_down: optional BetaComputerLeftMouseDownConfig or null`

                          `left_mouse_down`'s config overrides.

                          - `defer_loading: optional boolean or null`

                            Defer loading for this member. Must resolve to the same value on every enabled member of the toolset.

                          - `enabled: optional boolean or null`

                            Whether this member is offered to the model. The default is set per member, as described in the toolset's documentation. A member whose `enabled` resolves to `false` is withheld from the served schema.

                        - `left_mouse_up: optional BetaComputerLeftMouseUpConfig or null`

                          `left_mouse_up`'s config overrides.

                          - `defer_loading: optional boolean or null`

                            Defer loading for this member. Must resolve to the same value on every enabled member of the toolset.

                          - `enabled: optional boolean or null`

                            Whether this member is offered to the model. The default is set per member, as described in the toolset's documentation. A member whose `enabled` resolves to `false` is withheld from the served schema.

                        - `middle_click: optional BetaComputerMiddleClickConfig or null`

                          `middle_click`'s config overrides.

                          - `defer_loading: optional boolean or null`

                            Defer loading for this member. Must resolve to the same value on every enabled member of the toolset.

                          - `enabled: optional boolean or null`

                            Whether this member is offered to the model. The default is set per member, as described in the toolset's documentation. A member whose `enabled` resolves to `false` is withheld from the served schema.

                        - `mouse_move: optional BetaComputerMouseMoveConfig or null`

                          `mouse_move`'s config overrides.

                          - `defer_loading: optional boolean or null`

                            Defer loading for this member. Must resolve to the same value on every enabled member of the toolset.

                          - `enabled: optional boolean or null`

                            Whether this member is offered to the model. The default is set per member, as described in the toolset's documentation. A member whose `enabled` resolves to `false` is withheld from the served schema.

                        - `right_click: optional BetaComputerRightClickConfig or null`

                          `right_click`'s config overrides.

                          - `defer_loading: optional boolean or null`

                            Defer loading for this member. Must resolve to the same value on every enabled member of the toolset.

                          - `enabled: optional boolean or null`

                            Whether this member is offered to the model. The default is set per member, as described in the toolset's documentation. A member whose `enabled` resolves to `false` is withheld from the served schema.

                        - `screenshot: optional BetaComputerScreenshotConfig or null`

                          `screenshot`'s config overrides.

                          - `defer_loading: optional boolean or null`

                            Defer loading for this member. Must resolve to the same value on every enabled member of the toolset.

                          - `enabled: optional boolean or null`

                            Whether this member is offered to the model. The default is set per member, as described in the toolset's documentation. A member whose `enabled` resolves to `false` is withheld from the served schema.

                        - `scroll: optional BetaComputerScrollConfig or null`

                          `scroll`'s config overrides.

                          - `defer_loading: optional boolean or null`

                            Defer loading for this member. Must resolve to the same value on every enabled member of the toolset.

                          - `enabled: optional boolean or null`

                            Whether this member is offered to the model. The default is set per member, as described in the toolset's documentation. A member whose `enabled` resolves to `false` is withheld from the served schema.

                        - `triple_click: optional BetaComputerTripleClickConfig or null`

                          `triple_click`'s config overrides.

                          - `defer_loading: optional boolean or null`

                            Defer loading for this member. Must resolve to the same value on every enabled member of the toolset.

                          - `enabled: optional boolean or null`

                            Whether this member is offered to the model. The default is set per member, as described in the toolset's documentation. A member whose `enabled` resolves to `false` is withheld from the served schema.

                        - `wait: optional BetaComputerWaitConfig or null`

                          `wait`'s config overrides.

                          - `defer_loading: optional boolean or null`

                            Defer loading for this member. Must resolve to the same value on every enabled member of the toolset.

                          - `enabled: optional boolean or null`

                            Whether this member is offered to the model. The default is set per member, as described in the toolset's documentation. A member whose `enabled` resolves to `false` is withheld from the served schema.

                        - `zoom: optional BetaComputerZoomConfig or null`

                          `zoom`'s config overrides.

                          - `defer_loading: optional boolean or null`

                            Defer loading for this member. Must resolve to the same value on every enabled member of the toolset.

                          - `enabled: optional boolean or null`

                            Whether this member is offered to the model. The default is set per member, as described in the toolset's documentation. A member whose `enabled` resolves to `false` is withheld from the served schema.
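
                      To illustrate sparse overrides, this sketch disables zoom on a toolset entry and models which members are served. The types and the `isServed` helper are hypothetical.

                      ```typescript
                      // Hypothetical types mirroring the fields of a toolset entry.
                      type MemberConfig = { defer_loading?: boolean | null; enabled?: boolean | null };
                      interface ComputerToolset {
                        type: "computer_toolset_20260801";
                        configs?: Record<string, MemberConfig | null> | null;
                      }

                      // No `name`, `display_number`, or `enable_zoom`: zoom is set through `configs`.
                      const toolsetWithoutZoom: ComputerToolset = {
                        type: "computer_toolset_20260801",
                        configs: { zoom: { enabled: false } },
                      };

                      // Hypothetical helper. Every member is enabled by default, so an absent
                      // key resolves to true.
                      function isServed(entry: ComputerToolset, member: string): boolean {
                        return entry.configs?.[member]?.enabled ?? true;
                      }

                      const servesZoom = isServed(toolsetWithoutZoom, "zoom"); // false
                      const servesScreenshot = isServed(toolsetWithoutZoom, "screenshot"); // true
                      ```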

                    - `BetaToolTextEditor20250124 object`

                      - `type: "text_editor_20250124"`

                      - `name: "str_replace_editor"`

                        Name of the tool.

                        This is how the tool will be called by the model and in `tool_use` blocks.

                      - `allowed_callers: optional array of "direct" or "code_execution_20250825" or "code_execution_20260120" or "code_execution_20260521"`

                        - `"direct"`

                        - `"code_execution_20250825"`

                        - `"code_execution_20260120"`

                        - `"code_execution_20260521"`

                      - `cache_control: optional BetaCacheControlEphemeral or null`

                        Create a cache control breakpoint at this content block.

                      - `defer_loading: optional boolean`

                        If true, the tool is not included in the initial system prompt. It is loaded only when tool search returns it via a `tool_reference`.

                      - `input_examples: optional array of map[unknown]`

                      - `strict: optional boolean`

                        When true, guarantees schema validation on tool names and inputs.

                    - `BetaToolTextEditor20250429 object`

                      - `type: "text_editor_20250429"`

                      - `name: "str_replace_based_edit_tool"`

                        Name of the tool.

                        This is how the tool will be called by the model and in `tool_use` blocks.

                      - `allowed_callers: optional array of "direct" or "code_execution_20250825" or "code_execution_20260120" or "code_execution_20260521"`

                        - `"direct"`

                        - `"code_execution_20250825"`

                        - `"code_execution_20260120"`

                        - `"code_execution_20260521"`

                      - `cache_control: optional BetaCacheControlEphemeral or null`

                        Create a cache control breakpoint at this content block.

                      - `defer_loading: optional boolean`

                        If true, the tool is not included in the initial system prompt. It is loaded only when tool search returns it via a `tool_reference`.

                      - `input_examples: optional array of map[unknown]`

                      - `strict: optional boolean`

                        When true, guarantees schema validation on tool names and inputs.

                    - `BetaToolTextEditor20250728 object`

                      - `type: "text_editor_20250728"`

                      - `name: "str_replace_based_edit_tool"`

                        Name of the tool.

                        This is how the tool will be called by the model and in `tool_use` blocks.

                      - `allowed_callers: optional array of "direct" or "code_execution_20250825" or "code_execution_20260120" or "code_execution_20260521"`

                        - `"direct"`

                        - `"code_execution_20250825"`

                        - `"code_execution_20260120"`

                        - `"code_execution_20260521"`

                      - `cache_control: optional BetaCacheControlEphemeral or null`

                        Create a cache control breakpoint at this content block.

                      - `defer_loading: optional boolean`

                        If `true`, the tool is not included in the initial system prompt. It is loaded only when tool search returns it via a `tool_reference`.

                      - `input_examples: optional array of map[unknown]`

                      - `max_characters: optional number or null`

                        Maximum number of characters to display when viewing a file. If not specified, defaults to displaying the full file.

                        minimum: 1

                      - `strict: optional boolean`

                        When `true`, guarantees schema validation on tool names and inputs.
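
                      A minimal sketch of a `text_editor_20250728` definition that caps how much of a file is displayed. The field names come from the list above; the variable name and the limit of 10,000 characters are illustrative assumptions.

                      ```typescript
                      // Text editor tool definition with a cap on file views.
                      const textEditorTool = {
                        type: "text_editor_20250728",
                        name: "str_replace_based_edit_tool",
                        // Assumed value; must be at least 1. Omit it to display the full file.
                        max_characters: 10000,
                      };
                      ```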

                    - `BetaWebSearchTool20250305 object`

                      - `type: "web_search_20250305"`

                      - `name: "web_search"`

                        Name of the tool.

                        This is how the tool will be called by the model and in `tool_use` blocks.

                      - `allowed_callers: optional array of "direct" or "code_execution_20250825" or "code_execution_20260120" or "code_execution_20260521"`

                        - `"direct"`

                        - `"code_execution_20250825"`

                        - `"code_execution_20260120"`

                        - `"code_execution_20260521"`

                      - `allowed_domains: optional array of string or null`

                        If provided, only these domains will be included in results. Cannot be used alongside `blocked_domains`.

                      - `blocked_domains: optional array of string or null`

                        If provided, these domains will never appear in results. Cannot be used alongside `allowed_domains`.

                      - `cache_control: optional BetaCacheControlEphemeral or null`

                        Create a cache control breakpoint at this content block.

                      - `defer_loading: optional boolean`

                        If `true`, the tool is not included in the initial system prompt. It is loaded only when tool search returns it via a `tool_reference`.

                      - `max_uses: optional number or null`

                        Maximum number of times the tool can be used in the API request.

                        minimum: 1

                      - `strict: optional boolean`

                        When `true`, guarantees schema validation on tool names and inputs.

                      - `user_location: optional BetaUserLocation or null`

                        Parameters for the user's location. Used to provide more relevant search results.

                        - `type: "approximate"`

                        - `city: optional string or null`

                          The city of the user.

                          minLength: 1, maxLength: 255

                        - `country: optional string or null`

                          The two-letter [ISO country code](https://en.wikipedia.org/wiki/ISO_3166-1_alpha-2) of the user.

                          minLength: 2, maxLength: 2

                        - `region: optional string or null`

                          The region of the user.

                          minLength: 1, maxLength: 255

                        - `timezone: optional string or null`

                          The [IANA timezone](https://nodatime.org/TimeZones) of the user.

                          minLength: 1, maxLength: 255
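
                      A minimal sketch of a `web_search_20250305` definition that restricts results to an allowlist and supplies an approximate location. The domains, the `max_uses` value, and the location are placeholder assumptions.

                      ```typescript
                      // Web search tool limited to an allowlist of domains.
                      const webSearchTool = {
                        type: "web_search_20250305",
                        name: "web_search",
                        // Placeholder domains. blocked_domains is left out because
                        // it cannot be used alongside allowed_domains.
                        allowed_domains: ["example.com", "example.org"],
                        max_uses: 5, // assumed value; must be at least 1
                        // Placeholder location, used to make results more relevant.
                        user_location: {
                          type: "approximate",
                          city: "San Francisco",
                          region: "California",
                          country: "US", // two-letter ISO 3166-1 code
                          timezone: "America/Los_Angeles", // IANA timezone name
                        },
                      };
                      ```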

                    - `BetaWebFetchTool20250910 object`

                      - `type: "web_fetch_20250910"`

                      - `name: "web_fetch"`

                        Name of the tool.

                        This is how the tool will be called by the model and in `tool_use` blocks.

                      - `allowed_callers: optional array of "direct" or "code_execution_20250825" or "code_execution_20260120" or "code_execution_20260521"`

                        - `"direct"`

                        - `"code_execution_20250825"`

                        - `"code_execution_20260120"`

                        - `"code_execution_20260521"`

                      - `allowed_domains: optional array of string or null`

                        List of domains the tool is allowed to fetch from.

                      - `blocked_domains: optional array of string or null`

                        List of domains the tool is not allowed to fetch from.

                      - `cache_control: optional BetaCacheControlEphemeral or null`

                        Create a cache control breakpoint at this content block.

                      - `citations: optional BetaCitationsConfigParam or null`

                        Citations configuration for fetched documents. Citations are disabled by default.

                      - `defer_loading: optional boolean`

                        If `true`, the tool is not included in the initial system prompt. It is loaded only when tool search returns it via a `tool_reference`.

                      - `max_content_tokens: optional number or null`

                        Maximum number of tokens of web page text to include in the context. The limit is approximate and does not apply to binary content such as PDFs.

                        minimum: 1

                      - `max_uses: optional number or null`

                        Maximum number of times the tool can be used in the API request.

                        minimum: 1

                      - `strict: optional boolean`

                        When `true`, guarantees schema validation on tool names and inputs.

                      - `url_sources: optional BetaWebFetchURLSources or null`

                        Which sources contribute to the set of URLs the tool may fetch. If omitted, every source contributes.

                        - `client_tool_results: optional BetaWebFetchURLSourceAll or BetaWebFetchURLSourceNone or BetaWebFetchURLSourceOnly or BetaWebFetchURLSourceExcept`

                          Which client tools' results contribute fetchable URLs: `all`, `none`, or an `only` or `except` list of client tool names from `tools[]`.

                          - `BetaWebFetchURLSourceAll object`

                            The `url_sources` variant under which a source contributes in
                            full: every result of the tool filter's source, or all user input.

                            - `type: "all"`

                          - `BetaWebFetchURLSourceNone object`

                            The `url_sources` variant under which a source contributes nothing:
                            no result of the tool filter's source, or no user input.

                            - `type: "none"`

                          - `BetaWebFetchURLSourceOnly object`

                            The tool filter variant under which only the named tools' results
                            contribute.

                            - `type: "only"`

                            - `tools: array of BetaWebFetchURLSourceToolReference`

                              - `type: "tool_reference"`

                              - `name: string`

                          - `BetaWebFetchURLSourceExcept object`

                            The tool filter variant under which the results of every tool
                            except the named ones contribute.

                            - `type: "except"`

                            - `tools: array of BetaWebFetchURLSourceToolReference`

                              - `type: "tool_reference"`

                              - `name: string`

                        - `server_tool_results: optional BetaWebFetchURLSourceAll or BetaWebFetchURLSourceNone or BetaWebFetchURLSourceOnly or BetaWebFetchURLSourceExcept`

                          Which server tools' results contribute fetchable URLs: `all`, `none`, or an `only` or `except` list of server tool names from `tools[]`. Only `web_search` and `web_fetch` results ever contribute.

                          - `BetaWebFetchURLSourceAll object`

                            The `url_sources` variant under which a source contributes in
                            full: every result of the tool filter's source, or all user input.

                          - `BetaWebFetchURLSourceNone object`

                            The `url_sources` variant under which a source contributes nothing:
                            no result of the tool filter's source, or no user input.

                          - `BetaWebFetchURLSourceOnly object`

                            The tool filter variant under which only the named tools' results
                            contribute.

                          - `BetaWebFetchURLSourceExcept object`

                            The tool filter variant under which the results of every tool
                            except the named ones contribute.

                        - `user_input: optional BetaWebFetchURLSourceAll or BetaWebFetchURLSourceNone`

                          Whether URLs in user messages are fetchable: `all` or `none`.

                          - `BetaWebFetchURLSourceAll object`

                            The `url_sources` variant under which a source contributes in
                            full: every result of the tool filter's source, or all user input.

                          - `BetaWebFetchURLSourceNone object`

                            The `url_sources` variant under which a source contributes nothing:
                            no result of the tool filter's source, or no user input.
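
                      The three `url_sources` filters can be combined. This minimal sketch uses the object variants listed above; `lookup_ticket` is a hypothetical client tool assumed to be declared in `tools[]`, and the token limit is an assumed value.

                      ```typescript
                      // Web fetch tool with a narrowed set of fetchable URLs.
                      const webFetchTool = {
                        type: "web_fetch_20250910",
                        name: "web_fetch",
                        max_content_tokens: 20000, // assumed value; the limit is approximate
                        url_sources: {
                          // Only URLs returned by one client tool (hypothetical name).
                          client_tool_results: {
                            type: "only",
                            tools: [{ type: "tool_reference", name: "lookup_ticket" }],
                          },
                          // Exclude web_fetch results, so URLs in fetched pages do not contribute.
                          server_tool_results: {
                            type: "except",
                            tools: [{ type: "tool_reference", name: "web_fetch" }],
                          },
                          // URLs in user messages do not contribute.
                          user_input: { type: "none" },
                        },
                      };
                      ```

                      Because only `web_search` and `web_fetch` results ever contribute on the server side, excluding `web_fetch` leaves `web_search` as the only server source.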

                    - `BetaWebSearchTool20260209 object`

                      - `type: "web_search_20260209"`

                      - `name: "web_search"`

                        Name of the tool.

                        This is how the tool will be called by the model and in `tool_use` blocks.

                      - `allowed_callers: optional array of "direct" or "code_execution_20250825" or "code_execution_20260120" or "code_execution_20260521"`

                        - `"direct"`

                        - `"code_execution_20250825"`

                        - `"code_execution_20260120"`

                        - `"code_execution_20260521"`

                      - `allowed_domains: optional array of string or null`

                        If provided, only these domains will be included in results. Cannot be used alongside `blocked_domains`.

                      - `blocked_domains: optional array of string or null`

                        If provided, these domains will never appear in results. Cannot be used alongside `allowed_domains`.

                      - `cache_control: optional BetaCacheControlEphemeral or null`

                        Create a cache control breakpoint at this content block.

                      - `defer_loading: optional boolean`

                        If `true`, the tool is not included in the initial system prompt. It is loaded only when tool search returns it via a `tool_reference`.

                      - `max_uses: optional number or null`

                        Maximum number of times the tool can be used in the API request.

                        minimum: 1

                      - `strict: optional boolean`

                        When `true`, guarantees schema validation on tool names and inputs.

                      - `user_location: optional BetaUserLocation or null`

                        Parameters for the user's location. Used to provide more relevant search results.

                    - `BetaWebFetchTool20260209 object`

                      - `type: "web_fetch_20260209"`

                      - `name: "web_fetch"`

                        Name of the tool.

                        This is how the tool will be called by the model and in `tool_use` blocks.

                      - `allowed_callers: optional array of "direct" or "code_execution_20250825" or "code_execution_20260120" or "code_execution_20260521"`

                        - `"direct"`

                        - `"code_execution_20250825"`

                        - `"code_execution_20260120"`

                        - `"code_execution_20260521"`

                      - `allowed_domains: optional array of string or null`

                        List of domains the tool is allowed to fetch from.

                      - `blocked_domains: optional array of string or null`

                        List of domains the tool is not allowed to fetch from.

                      - `cache_control: optional BetaCacheControlEphemeral or null`

                        Create a cache control breakpoint at this content block.

                      - `citations: optional BetaCitationsConfigParam or null`

                        Citations configuration for fetched documents. Citations are disabled by default.

                      - `defer_loading: optional boolean`

                        If `true`, the tool is not included in the initial system prompt. It is loaded only when tool search returns it via a `tool_reference`.

                      - `max_content_tokens: optional number or null`

                        Maximum number of tokens of web page text to include in the context. The limit is approximate and does not apply to binary content such as PDFs.

                        minimum: 1

                      - `max_uses: optional number or null`

                        Maximum number of times the tool can be used in the API request.

                        minimum: 1

                      - `strict: optional boolean`

                        When `true`, guarantees schema validation on tool names and inputs.

                      - `url_sources: optional BetaWebFetchURLSources or null`

                        Which sources contribute to the set of URLs the tool may fetch. If omitted, every source contributes.

                    - `BetaWebFetchTool20260309 object`

                      Web fetch tool with a `use_cache` parameter for bypassing cached content.

                      - `type: "web_fetch_20260309"`

                      - `name: "web_fetch"`

                        Name of the tool.

                        This is how the tool will be called by the model and in `tool_use` blocks.

                      - `allowed_callers: optional array of "direct" or "code_execution_20250825" or "code_execution_20260120" or "code_execution_20260521"`

                        - `"direct"`

                        - `"code_execution_20250825"`

                        - `"code_execution_20260120"`

                        - `"code_execution_20260521"`

                      - `allowed_domains: optional array of string or null`

                        List of domains the tool is allowed to fetch from.

                      - `blocked_domains: optional array of string or null`

                        List of domains the tool is not allowed to fetch from.

                      - `cache_control: optional BetaCacheControlEphemeral or null`

                        Create a cache control breakpoint at this content block.

                      - `citations: optional BetaCitationsConfigParam or null`

                        Citations configuration for fetched documents. Citations are disabled by default.

                      - `defer_loading: optional boolean`

                        If `true`, the tool is not included in the initial system prompt. It is loaded only when tool search returns it via a `tool_reference`.

                      - `max_content_tokens: optional number or null`

                        Maximum number of tokens of web page text to include in the context. The limit is approximate and does not apply to binary content such as PDFs.

                        minimum: 1

                      - `max_uses: optional number or null`

                        Maximum number of times the tool can be used in the API request.

                        minimum: 1

                      - `strict: optional boolean`

                        When `true`, guarantees schema validation on tool names and inputs.

                      - `url_sources: optional BetaWebFetchURLSources or null`

                        Which sources contribute to the set of URLs the tool may fetch. If omitted, every source contributes.

                      - `use_cache: optional boolean`

                        Whether to use cached content. Set to `false` to bypass the cache and fetch fresh content. Do this only when the user explicitly requests fresh content or when fetching rapidly changing sources.
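
                      A minimal sketch of how a client might follow the `use_cache` guidance above. The helper `buildFetchTool` and its `needsFresh` parameter are hypothetical and not part of the API.

                      ```typescript
                      // Hypothetical helper: bypass the cache only when fresh content is needed,
                      // e.g. the user asked for it or the source changes rapidly.
                      function buildFetchTool(needsFresh: boolean) {
                        return {
                          type: "web_fetch_20260309",
                          name: "web_fetch",
                          use_cache: !needsFresh,
                        };
                      }

                      const cachedFetch = buildFetchTool(false); // use_cache: true
                      const freshFetch = buildFetchTool(true); // use_cache: false
                      ```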

                    - `BetaWebSearchTool20260318 object`

                      - `type: "web_search_20260318"`

                      - `name: "web_search"`

                        Name of the tool.

                        This is how the tool will be called by the model and in `tool_use` blocks.

                      - `allowed_callers: optional array of "direct" or "code_execution_20250825" or "code_execution_20260120" or "code_execution_20260521"`

                        - `"direct"`

                        - `"code_execution_20250825"`

                        - `"code_execution_20260120"`

                        - `"code_execution_20260521"`

                      - `allowed_domains: optional array of string or null`

                        If provided, only these domains will be included in results. Cannot be used alongside `blocked_domains`.

                      - `blocked_domains: optional array of string or null`

                        If provided, these domains will never appear in results. Cannot be used alongside `allowed_domains`.

                      - `cache_control: optional BetaCacheControlEphemeral or null`

                        Create a cache control breakpoint at this content block.

                      - `defer_loading: optional boolean`

                        If `true`, the tool is not included in the initial system prompt. It is loaded only when tool search returns it via a `tool_reference`.

                      - `max_uses: optional number or null`

                        Maximum number of times the tool can be used in the API request.

                        minimum: 1

                      - `response_inclusion: optional "full" or "excluded"`

                        How this tool's result blocks appear in the API response when the result was consumed by a completed `code_execution` call in the same turn. `"full"` returns the complete content (default). `"excluded"` drops the nested `server_tool_use` and result block pair entirely. Results from direct calls, or from `code_execution` calls that paused before completing, are always returned in full so they can be sent back on the next turn.

                        - `"full"`

                        - `"excluded"`

                      - `strict: optional boolean`

                        When `true`, guarantees schema validation on tool names and inputs.

                      - `user_location: optional BetaUserLocation or null`

                        Parameters for the user's location. Used to provide more relevant search results.
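
                      The `response_inclusion` rule above can be sketched as a tool definition plus a predicate. The choice of callers is an assumption (a matching code execution tool is assumed to be declared), and `isReturned` is a hypothetical helper that restates the rule, not an API call.

                      ```typescript
                      type ResponseInclusion = "full" | "excluded";

                      // Web search callable directly or from code execution (assumed callers).
                      const searchTool = {
                        type: "web_search_20260318",
                        name: "web_search",
                        allowed_callers: ["direct", "code_execution_20260120"],
                        response_inclusion: "excluded" as ResponseInclusion,
                      };

                      // Hypothetical helper: a result is dropped only when the setting is
                      // "excluded" and a completed code_execution call in the same turn consumed it.
                      function isReturned(
                        inclusion: ResponseInclusion,
                        viaCodeExecution: boolean,
                        callCompleted: boolean,
                      ): boolean {
                        return !(inclusion === "excluded" && viaCodeExecution && callCompleted);
                      }
                      ```

                      With this definition, a direct call or a paused `code_execution` call still returns its result; only a completed `code_execution` call has its nested pair dropped.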

                    - `BetaWebFetchTool20260318 object`

                      - `type: "web_fetch_20260318"`

                      - `name: "web_fetch"`

                        Name of the tool.

                        This is how the tool will be called by the model and in `tool_use` blocks.

                      - `allowed_callers: optional array of "direct" or "code_execution_20250825" or "code_execution_20260120" or "code_execution_20260521"`

                        - `"direct"`

                        - `"code_execution_20250825"`

                        - `"code_execution_20260120"`

                        - `"code_execution_20260521"`

                      - `allowed_domains: optional array of string or null`

                        List of domains the tool is allowed to fetch from.

                      - `blocked_domains: optional array of string or null`

                        List of domains the tool is not allowed to fetch from.

                      - `cache_control: optional BetaCacheControlEphemeral or null`

                        Create a cache control breakpoint at this content block.

                      - `citations: optional BetaCitationsConfigParam or null`

                        Citations configuration for fetched documents. Citations are disabled by default.

                      - `defer_loading: optional boolean`

                        If `true`, the tool is not included in the initial system prompt. It is loaded only when tool search returns it via a `tool_reference`.

                      - `max_content_tokens: optional number or null`

                        Maximum number of tokens of web page text to include in the context. The limit is approximate and does not apply to binary content such as PDFs.

                        minimum: 1

                      - `max_uses: optional number or null`

                        Maximum number of times the tool can be used in the API request.

                        minimum: 1

                      - `response_inclusion: optional "full" or "excluded"`

                        How this tool's result blocks appear in the API response when the result was consumed by a completed `code_execution` call in the same turn. `"full"` returns the complete content (default). `"excluded"` drops the nested `server_tool_use` and result block pair entirely. Results from direct calls, or from `code_execution` calls that paused before completing, are always returned in full so they can be sent back on the next turn.

                        - `"full"`

                        - `"excluded"`

                      - `strict: optional boolean`

                        When `true`, guarantees schema validation on tool names and inputs.

                      - `url_sources: optional BetaWebFetchURLSources or null`

                        Which sources contribute to the set of URLs the tool may fetch. If omitted, every source contributes.

                      - `use_cache: optional boolean`

                        Whether to use cached content. Set to `false` to bypass the cache and fetch fresh content. Do this only when the user explicitly requests fresh content or when fetching rapidly changing sources.

                    - `BetaAdvisorTool20260301 object`

                      - `type: "advisor_20260301"`

                      - `model: Model`

                        The model that will complete your prompt.

                        See [models](https://docs.anthropic.com/en/docs/models-overview) for additional details and options.

                        - `"claude-opus-5-6"`

                          Powerful intelligence for coding, knowledge work, and long-running agents

                        - `"claude-sonnet-5-6"`

                          Efficient model for coding and agents

                        - `"claude-fable-5-2"`

                          Built for the most ambitious work in coding, enterprise workflows, and the sciences

                        - `"claude-mythos-5-2"`

                          Built for the most demanding cybersecurity and life sciences research, available through verification programs

                        - `"claude-haiku-5-5"`

                          Fastest model for high-volume, real-time tasks

                        - `"claude-sonnet-5-5"`

                          Efficient model for coding and agents

                        - `"claude-fable-5-1"`

                          Frontier intelligence for ambitious tasks across coding, scientific discovery, and enterprise workflows

                        - `"claude-opus-5-5"`

                          Powerful intelligence for coding, knowledge work, and long-running agents

                        - `"claude-mythos-5-1"`

                          Our most capable model for cybersecurity and biology research, available through trusted access programs

                        - `"claude-sonnet-5"`

                          Efficient model for coding and agents

                        - `"claude-fable-5"`

                          Next generation of intelligence for the hardest knowledge work and coding problems

                        - `"claude-mythos-5"`

                          Most capable model for cybersecurity and biology research

                        - `"claude-opus-5"`

                          Powerful intelligence for long-running agents and coding

                        - `"claude-opus-4-8"`

                          Powerful intelligence for long-running agents and coding

                        - `"claude-opus-4-7"`

                          Powerful intelligence for long-running agents and coding

                        - `"claude-opus-4-6"`

                          Powerful intelligence for long-running agents and coding

                        - `"claude-sonnet-4-6"`

                          Best combination of speed and intelligence

                        - `"claude-haiku-4-5"`

                        - `"claude-haiku-4-5-20251001"`

                        - `"claude-opus-4-5"`

                          **Deprecated**: Will reach end-of-life on January 22, 2027. Please migrate to `claude-opus-5-5`. Visit [model deprecations](https://docs.anthropic.com/en/docs/resources/model-deprecations) for more information.

                          Powerful intelligence for long-running agents and coding

                        - `"claude-opus-4-5-20251101"`

                          **Deprecated**: Will reach end-of-life on January 22, 2027. Please migrate to `claude-opus-5-5`. Visit [model deprecations](https://docs.anthropic.com/en/docs/resources/model-deprecations) for more information.

                          Powerful intelligence for long-running agents and coding

                        - `string`

                      - `name: "advisor"`

                        Name of the tool.

                        This is how the tool will be called by the model and in `tool_use` blocks.

                      - `allowed_callers: optional array of "direct" or "code_execution_20250825" or "code_execution_20260120" or "code_execution_20260521"`

                        - `"direct"`

                        - `"code_execution_20250825"`

                        - `"code_execution_20260120"`

                        - `"code_execution_20260521"`

                      - `cache_control: optional BetaCacheControlEphemeral or null`

                        Create a cache control breakpoint at this content block.

                      - `caching: optional BetaCacheControlEphemeral or null`

                        Caching for the advisor's own prompt. When set, each advisor call writes a cache entry at the given TTL so subsequent calls in the same conversation read the stable prefix. When omitted, the advisor prompt is not cached.

                      - `defer_loading: optional boolean`

                        If `true`, the tool is not included in the initial system prompt. It is loaded only when tool search returns it via a `tool_reference`.

                      - `max_tokens: optional number or null`

                        Bounds the advisor's total output (thinking + text) per call. When the advisor hits this cap, the returned `advisor_result` or `advisor_redacted_result` block carries `stop_reason: "max_tokens"`, and a truncation note is appended to the advice text the worker model sees (inside the encrypted blob in redacted mode). When set, the API also passes the advisor its remaining-token budget, so the advisor shapes its output toward the cap. When omitted, the advisor model's default output cap applies and the API doesn't pass a budget.

                        minimum: 1024

                      - `max_uses: optional number or null`

                        Maximum number of times the tool can be used in the API request.

                        minimum: 1

                      - `strict: optional boolean`

                        When `true`, guarantees schema validation on tool names and inputs.
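
                      A minimal sketch of an advisor definition with a per-call output cap and caching of the advisor's own prompt. The model choice and numeric limits are assumed values, and the `caching` object assumes the usual `{ type: "ephemeral", ttl }` shape of `BetaCacheControlEphemeral`.

                      ```typescript
                      // Advisor tool with bounded output and a cached advisor prompt.
                      const advisorTool = {
                        type: "advisor_20260301",
                        name: "advisor",
                        model: "claude-opus-5-5", // assumed choice from the model list
                        max_tokens: 4096, // assumed value; thinking + text per call, minimum 1024
                        max_uses: 3, // assumed value; calls allowed in the request
                        // Assumed shape. Caches the advisor's prompt, unlike cache_control,
                        // which sets a breakpoint at this block.
                        caching: { type: "ephemeral", ttl: "5m" },
                      };
                      ```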

                    - `BetaToolSearchToolBM25_20251119 object`

                      - `type: "tool_search_tool_bm25_20251119" or "tool_search_tool_bm25"`

                        - `"tool_search_tool_bm25_20251119"`

                        - `"tool_search_tool_bm25"`

                      - `name: "tool_search_tool_bm25"`

                        Name of the tool.

                        This is how the tool will be called by the model and in `tool_use` blocks.

                      - `allowed_callers: optional array of "direct" or "code_execution_20250825" or "code_execution_20260120" or "code_execution_20260521"`

                        - `"direct"`

                        - `"code_execution_20250825"`

                        - `"code_execution_20260120"`

                        - `"code_execution_20260521"`

                      - `cache_control: optional BetaCacheControlEphemeral or null`

                        Create a cache control breakpoint at this content block.

                      - `defer_loading: optional boolean`

                        If `true`, the tool is not included in the initial system prompt. It is loaded only when tool search returns it via a `tool_reference`.

                      - `strict: optional boolean`

                        When `true`, guarantees schema validation on tool names and inputs.

                    - `BetaToolSearchToolRegex20251119 object`

                      - `type: "tool_search_tool_regex_20251119" or "tool_search_tool_regex"`

                        - `"tool_search_tool_regex_20251119"`

                        - `"tool_search_tool_regex"`

                      - `name: "tool_search_tool_regex"`

                        Name of the tool.

                        This is how the tool will be called by the model and in `tool_use` blocks.

                      - `allowed_callers: optional array of "direct" or "code_execution_20250825" or "code_execution_20260120" or "code_execution_20260521"`

                        - `"direct"`

                        - `"code_execution_20250825"`

                        - `"code_execution_20260120"`

                        - `"code_execution_20260521"`

                      - `cache_control: optional BetaCacheControlEphemeral or null`

                        Create a cache control breakpoint at this content block.

                      - `defer_loading: optional boolean`

                        If `true`, the tool is not included in the initial system prompt. It is loaded only when tool search returns it via a `tool_reference`.

                      - `strict: optional boolean`

                        When `true`, guarantees schema validation on tool names and inputs.
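
                      Tool search works together with `defer_loading`. This minimal sketch pairs the regex search tool with one deferred tool; deferring the text editor is an illustrative assumption, and `ToolSketch` is a hypothetical type covering only the fields used.

                      ```typescript
                      // Hypothetical type: only the fields this sketch needs.
                      interface ToolSketch {
                        type: string;
                        name: string;
                        defer_loading?: boolean;
                      }

                      const tools: ToolSketch[] = [
                        // Not deferred, so the model can use it to find other tools.
                        { type: "tool_search_tool_regex_20251119", name: "tool_search_tool_regex" },
                        // Assumed choice: loaded only once tool search returns a tool_reference to it.
                        {
                          type: "text_editor_20250728",
                          name: "str_replace_based_edit_tool",
                          defer_loading: true,
                        },
                      ];

                      // Names of the tools included in the initial system prompt.
                      const initialTools = tools.filter((t) => !t.defer_loading).map((t) => t.name);
                      ```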

                    - `BetaMCPToolset object`

                      Configuration for a group of tools from an MCP server.

                      Sets `enabled` and `defer_loading` for all tools from an MCP server,
                      with optional per-tool overrides.

                      - `type: "mcp_toolset"`

                      - `mcp_server_name: string`

                        Name of the MCP server whose tools this toolset configures.

                        minLength: 1, maxLength: 255

                      - `cache_control: optional BetaCacheControlEphemeral or null`

                        Create a cache control breakpoint at this content block.

                      - `configs: optional map[BetaMCPToolConfig] or null`

                        Configuration overrides for specific tools, keyed by tool name.

                        - `defer_loading: optional boolean`

                        - `enabled: optional boolean`

                      - `default_config: optional BetaMCPToolDefaultConfig`

                        Default configuration applied to all tools from this server.

                        - `defer_loading: optional boolean`

                        - `enabled: optional boolean`

                      - `tools: optional array of BetaMCPToolParam or null`

                        A pinned copy of the server's tool listing. When present, the server is not asked for its tools before sampling; the toolset's tools are exactly these entries, with `default_config` and `configs` applied. Copy it from the `mcp_tool_listing` block of an earlier response.

                        - `input_schema: map[unknown]`

                          The tool's input schema as the MCP server lists it, verbatim.

                        - `name: string`

                          The tool's name as the MCP server lists it (not prefixed with the server name).

                          minLength: 1

                        - `description: optional string or null`

                          The tool's description as the MCP server lists it.

                    - `BetaWaitTool20261101 object`

                      The tool that the model calls when it has nothing to do until a running
                      tool call has a result.

                      Declare it from the first request of a conversation, so that `tools` does not
                      change midway. A request must declare it once `messages` holds a `tool_result`
                      whose `status` is `running`, or a later result for the same call.

                      The API does not wait. After a `wait` call, send your next request when a
                      result is ready, or when any `timeout_seconds` in the `wait` call's input or
                      your `max_wait_seconds` has passed. In that request, answer the `wait` call
                      with a `tool_result` of its own, and send each ready result as a `tool_result`
                      with the `tool_use_id` of the call that it belongs to.

                      - `type: "wait_20261101"`

                      - `name: "wait"`

                        Name of the tool.

                        The model calls the tool by this name, and the name appears in `tool_use` blocks.

                      - `cache_control: optional BetaCacheControlEphemeral or null`

                        Create a cache control breakpoint at this content block.

                      - `max_wait_seconds: optional number`

                        The longest that one wait may last, in seconds. The model is told this limit. The API does not enforce it, so your code must end the wait.

                        minimum: 1, maximum: 86400

              - `cache_control: optional BetaCacheControlEphemeral or null`

                Create a cache control breakpoint at this content block.

            - `BetaRequestToolRemovalBlock object`

              Mid-conversation directive to withdraw a tool.

              `tool` references a tool (or MCP toolset) by name: one declared in the
              request's `tools` or defined earlier in `messages`. The tool is no longer
              offered to the model from this point in the conversation onward.

              - `type: "tool_removal"`

              - `tool: BetaToolChangeToolReference or BetaToolChangeMCPToolReference or BetaToolChangeMCPToolsetReference`

                - `BetaToolChangeToolReference object`

                  Reference to a single tool, by the name the model uses to call it: a
                  tool declared in `tools` or defined by an earlier `tool_addition`
                  block. Does not accept the composed `{server}_{name}` form the server
                  assigns to MCP-resolved tools; use `mcp_tool_reference` or
                  `mcp_toolset_reference` for those.

                - `BetaToolChangeMCPToolReference object`

                  Reference to a single MCP tool by its server and remote name; the
                  same `server_name`/`name` pair `mcp_tool_use` carries.

                - `BetaToolChangeMCPToolsetReference object`

                  Reference to every tool in the named MCP server's toolset.

              - `cache_control: optional BetaCacheControlEphemeral or null`

                Create a cache control breakpoint at this content block.

        - `BetaRequestToolAdditionBlock object`

          Mid-conversation directive to make a tool available.

          `tool` is a reference to a tool (or MCP toolset) declared in the
          request's `tools`. Under the `inline-tools-2026-09-15` beta it may
          instead be a reference to a tool defined earlier in `messages`, or a
          `tool_definition` object that carries an inline tool definition in
          `definition` (the same object a `tools` entry holds). An `mcp_toolset`
          definition also requires `mcp-client-2026-09-15` or a later MCP beta. The tool is
          offered to the model from this point in the conversation onward.

        - `BetaRequestToolRemovalBlock object`

          Mid-conversation directive to withdraw a tool.

          `tool` references a tool (or MCP toolset) by name: one declared in the
          request's `tools` or defined earlier in `messages`. The tool is no longer
          offered to the model from this point in the conversation onward.

        - `BetaMCPToolListingBlockParam object`

          The tool listing that an MCP server returned while an earlier response was
          being produced, exactly as that response carried it. If you send the
          assistant message back unchanged, including this block, the API uses this
          listing for the matching `mcp_toolset` instead of asking the MCP server again.

          - `type: "mcp_tool_listing"`

          - `mcp_server_name: string`

            The name of the MCP server this listing came from, as `mcp_servers` declares it.

            minLength: 1, maxLength: 255

          - `tools: array of BetaMCPToolParam`

            The server's tools, exactly as the response listed them.

            - `input_schema: map[unknown]`

              The tool's input schema as the MCP server lists it, verbatim.

            - `name: string`

              The tool's name as the MCP server lists it (not prefixed with the server name).

              minLength: 1

            - `description: optional string or null`

              The tool's description as the MCP server lists it.

        - `BetaFallbackBlockParam object`

          A `fallback` block echoed back from a prior response.

          Accepted in `messages[].content`. It is not rendered into the prompt, and it
          is not validated against the request's `fallbacks` chain or top-level `model`.

          When you send the assistant turn back, keep this block in its
          original position. The block marks the boundary between content produced
          before and after a fallback hop, and the server relies on that boundary
          to validate the turn. When runs of thinking blocks sit on both sides of the
          boundary, omitting the block merges them into one span that the server cannot
          validate, so the request is rejected. Moving the block into the middle of a
          single run is also rejected. Between non-thinking blocks, the block's
          placement has no effect on thinking validation.

          When you send the turn back, you must leave out some blocks from before
          the turn's final `fallback` block. Do not send a `tool_result` for a
          `tool_use` block that you left out.

          See the [refusals and fallback guide](https://platform.claude.com/docs/en/build-with-claude/refusals-and-fallback?sdk=http#continuing-the-conversation) to learn which blocks to keep.

          - `type: "fallback"`

          - `from: BetaFallbackInfoParam`

            Identifies one hop of a fallback transition.

            - `model: Model`

              The model that will complete your prompt.

              See [models](https://docs.anthropic.com/en/docs/models-overview) for additional details and options.

          - `to: BetaFallbackInfoParam`

            Identifies one hop of a fallback transition.

          - `trigger: optional unknown`

            The response block's `trigger`, echoed verbatim. Accepted and ignored by the server; any object or `null` is allowed.

    - `role: "user"`

  - `BetaAssistantMessageParam object`

    - `content: BetaMessageContentParam`

    - `role: "assistant"`

  - `BetaSystemMessageParam object`

    - `role: "system"`

    - `clear_at: optional "next_user_message" or "never" or null`

      How long this system message's text stays in front of the model. `"never"` (the default) renders it on every request that includes it. `"next_user_message"` renders it only for the user turn it follows: once a later `role: "user"` message exists in `messages`, the system message stays in the array (send it unchanged) but is no longer shown to the model. Only permitted on `role: "system"` messages.

      - `"next_user_message"`

      - `"never"`

    - `content: optional string or array of BetaTextBlockParam or BetaRequestToolAdditionBlock or BetaRequestToolRemovalBlock`

      - `string`

      - `Blocks = array of BetaTextBlockParam or BetaRequestToolAdditionBlock or BetaRequestToolRemovalBlock`

        - `BetaTextBlockParam object`

        - `BetaRequestToolAdditionBlock object`

          Mid-conversation directive to make a tool available.

          `tool` is a reference to a tool (or MCP toolset) declared in the
          request's `tools`. Under the `inline-tools-2026-09-15` beta it may
          instead be a reference to a tool defined earlier in `messages`, or a
          `tool_definition` object that carries an inline tool definition in
          `definition` (the same object a `tools` entry holds). An `mcp_toolset`
          definition also requires `mcp-client-2026-09-15` or a later MCP beta. The tool is
          offered to the model from this point in the conversation onward.

        - `BetaRequestToolRemovalBlock object`

          Mid-conversation directive to withdraw a tool.

          `tool` references a tool (or MCP toolset) by name: one declared in the
          request's `tools` or defined earlier in `messages`. The tool is no longer
          offered to the model from this point in the conversation onward.

    - `output_config: optional BetaSystemMessageOutputConfig or null`

      Per-message output configuration on a `role: "system"` input message.

      Fields here apply per turn; `format` remains top-level only. An
      empty `{}` is accepted on a message that carries content; a message
      with neither `content` nor `output_config` fields is rejected.

      - `effort: optional "low" or "medium" or "high" or 2 more or null`

        How much effort the model should put into its response. Higher effort levels may result in more thorough analysis but take longer.

        Valid values are `low`, `medium`, `high`, `xhigh`, and `max`.

        - `"low"`

        - `"medium"`

        - `"high"`

        - `"xhigh"`

        - `"max"`

- `model: Model`

  The model that will complete your prompt.

  See [models](https://docs.anthropic.com/en/docs/models-overview) for additional details and options.

- `billing_policy: optional BetaBillingPolicy or null`

  Declares which organization is billed when this body is sent to `/v1/messages`. Accepted here so that you can count the tokens of the exact body you will send, and otherwise ignored: counting tokens bills nobody, so no user profile is required.

  - `type: "billing_policy"`

  - `bill_to: optional BetaBillTo`

    Who is billed. `self`, the default, bills your organization, as if `billing_policy` were omitted. `user_profile` bills the customer behind the user profile the request names; if that customer has not linked an Anthropic organization to the profile, or has not allowed your organization to bill it, the request is rejected rather than billed to you.

    - `"self"`

    - `"user_profile"`

- `cache_control: optional BetaCacheControlEphemeral or null`

  Top-level cache control automatically applies a `cache_control` marker to the last cacheable block in the request.

- `compaction: optional BetaCompactionConfig or null`

  Compaction configuration.

  When set on `POST /v1/messages`, the request is a compaction request: the conversation in `messages` is summarized, and the response holds only the resulting `compaction` block (`stop_reason` `"compaction"`). Later requests send that block first in `messages`, in place of the messages it summarizes. `POST /v1/messages/count_tokens` accepts this parameter and ignores it: the count it returns is for the conversation in `messages` as sent. Cannot be combined with `context_management`.

  - `type: "summarize"`

  - `instructions: optional string or null`

    Replaces the server's default summarization prompt for this request. An empty or whitespace-only value counts as absent.

    maxLength: 16384

- `context_management: optional BetaContextManagementConfig or null`

  Context management configuration.

  Controls how Claude manages context across multiple requests, such as whether to clear tool results.

  - `edits: optional array of BetaClearToolUses20250919Edit or BetaClearThinking20251015Edit or BetaCompact20260112Edit`

    List of context management edits to apply.

    - `BetaClearToolUses20250919Edit object`

      - `type: "clear_tool_uses_20250919"`

      - `clear_at_least: optional BetaInputTokensClearAtLeast or null`

        Minimum number of tokens that must be cleared when triggered. Context will only be modified if at least this many tokens can be removed.

        - `type: "input_tokens"`

        - `value: number`

          minimum: 0

      - `clear_tool_inputs: optional boolean or array of string or null`

        Whether to clear all tool inputs (boolean), or which specific tool inputs to clear (array).

        - `boolean`

        - `array of string`

      - `exclude_tools: optional array of string or null`

        Names of tools whose uses are never cleared.

      - `keep: optional BetaToolUsesKeep`

        Number of tool uses to retain in the conversation.

        - `type: "tool_uses"`

        - `value: number`

          minimum: 0

      - `trigger: optional BetaInputTokensTrigger or BetaToolUsesTrigger`

        Condition that triggers the context management strategy.

        - `BetaInputTokensTrigger object`

          - `type: "input_tokens"`

          - `value: number`

            minimum: 1

        - `BetaToolUsesTrigger object`

          - `type: "tool_uses"`

          - `value: number`

            minimum: 1

    - `BetaClearThinking20251015Edit object`

      - `type: "clear_thinking_20251015"`

      - `keep: optional BetaThinkingTurns or BetaAllThinkingTurns or "all"`

        Number of most recent assistant turns whose thinking blocks are kept. Thinking blocks in older turns are removed.

        - `BetaThinkingTurns object`

          - `type: "thinking_turns"`

          - `value: number`

            minimum: 1

        - `BetaAllThinkingTurns object`

          - `type: "all"`

        - `"all"`

    - `BetaCompact20260112Edit object`

      Automatically compacts older context when the configured trigger threshold is reached.

      - `type: "compact_20260112"`

      - `instructions: optional string or null`

        Additional instructions for summarization.

      - `pause_after_compaction: optional boolean`

        Whether to pause after compaction and return the compaction block to the user.

      - `trigger: optional BetaInputTokensTrigger or null`

        When to trigger compaction. Defaults to 150,000 input tokens.

- `mcp_servers: optional array of BetaRequestMCPServerURLDefinition`

  MCP servers to use in this request.

  maxItems: 20

  - `type: "url"`

  - `name: string`

  - `url: string`

  - `authorization_token: optional string or null`

  - `tool_configuration: optional BetaRequestMCPServerToolConfiguration or null`

    - `allowed_tools: optional array of string or null`

    - `enabled: optional boolean or null`

- `output_config: optional BetaOutputConfig`

  Configuration options for the model's output, such as the output format.

  - `effort: optional "low" or "medium" or "high" or 2 more or null`

    How much effort the model should put into its response. Higher effort levels may result in more thorough analysis but take longer.

    Valid values are `low`, `medium`, `high`, `xhigh`, and `max`.

    - `"low"`

    - `"medium"`

    - `"high"`

    - `"xhigh"`

    - `"max"`

  - `format: optional BetaJSONOutputFormat or null`

    A schema that specifies Claude's output format in responses. See [structured outputs](https://platform.claude.com/docs/en/build-with-claude/structured-outputs?sdk=http).

    - `type: "json_schema"`

    - `schema: map[unknown]`

      The JSON schema of the format.

  - `task_budget: optional BetaTokenTaskBudget or null`

    Configuration for token budget tracking across contexts.

    - `type: "tokens"`

      The budget type. Currently only `"tokens"` is supported.

    - `total: number`

      Total token budget across all contexts in the session.

      minimum: 1024

    - `remaining: optional number or null`

      Remaining tokens in the budget. Use this to track usage across contexts when implementing compaction client-side. Defaults to `total` if not provided.

      minimum: 0

- `resumption: optional BetaResumptionParam or null`

  Accepted here so that you can count the tokens of a request that continues a paused turn. The request must match the paused request in the fields that this endpoint accepts. The count includes the block that the resumption token stands for, and counting does not use up the resumption token.

  - `BetaResumptionEnabled object`

    Pause the turn at a limit.

    - `type: "enabled"`

    - `token: optional string or null`

      The token in `stop_details.resumption` of the response that this request continues.

  - `BetaResumptionDisabled object`

    End the response at a limit.

    - `type: "disabled"`

- `speed: optional "standard" or "fast" or null`

  The inference speed mode for this request. `"fast"` enables high output-tokens-per-second inference.

  Some models require the `fast-mode-2026-02-01` beta header when `speed` is `"fast"`. See [fast mode](https://platform.claude.com/docs/en/build-with-claude/fast-mode?sdk=http) to learn which models do.

  - `"standard"`

  - `"fast"`

- `system: optional string or array of BetaTextBlockParam`

  System prompt.

  A system prompt is a way of providing context and instructions to Claude, such as specifying a particular goal or role. See our [guide to system prompts](https://platform.claude.com/docs/en/build-with-claude/prompt-engineering/claude-prompting-best-practices?sdk=http#give-claude-a-role).

  - `string`

  - `array of BetaTextBlockParam`

    - `type: "text"`

    - `text: string`

      minLength: 1

    - `cache_control: optional BetaCacheControlEphemeral or null`

      Create a cache control breakpoint at this content block.

    - `citations: optional array of BetaTextCitationParam or null`

- `thinking: optional BetaThinkingConfigParam`

  Configuration for Claude's thinking.

  With `{"type": "adaptive"}`, Claude decides when and how much to think. With `{"type": "enabled"}` (manual extended thinking), you set a `budget_tokens` of at least 1,024. Thinking tokens count toward your `max_tokens` limit.

  Which `type` values are accepted, and what happens when you omit `thinking`, depend on the model. See [thinking](https://platform.claude.com/docs/en/build-with-claude/thinking?sdk=http#configuring-thinking) for each model's behavior.

  - `BetaThinkingConfigEnabled object`

    - `type: "enabled"`

    - `budget_tokens: number`

      Determines how many tokens Claude can use for its internal reasoning process. Larger budgets can enable more thorough analysis for complex problems, improving response quality.

      Must be ≥1024 and less than `max_tokens`.

      See [extended thinking](https://platform.claude.com/docs/en/build-with-claude/extended-thinking?sdk=http) for details.

      minimum: 1024

    - `block_binding: optional BetaThinkingBlockBinding or null`

      Controls for block binding: what happens when a thinking block that this request sends back fails the conversation check. If the value is `null`, absent, or an empty object, every default applies.

      - `prefix_mismatch_behavior: optional BetaThinkingPrefixMismatchBehavior or null`

        What happens when a thinking block in `messages` fails the conversation check (it was created in a different conversation, or the messages before it have changed since). `"error"` (the default) fails the request with a 400 error. `"drop_block"` removes the failing blocks and the request proceeds; each removal is reported in `input_transformations`.

        - `"error"`

        - `"drop_block"`

    - `display: optional "summarized" or "omitted" or "updates" or "titles" or null`

      Controls how thinking content appears in the response. When set to `summarized`, thinking is returned normally. When set to `omitted`, thinking content is redacted but a signature is returned for multi-turn continuity. The default depends on the model; see [Controlling thinking display](https://platform.claude.com/docs/en/build-with-claude/thinking?sdk=http#controlling-thinking-display).

      - `"summarized"`

      - `"omitted"`

      - `"updates"`

      - `"titles"`

  - `BetaThinkingConfigDisabled object`

    - `type: "disabled"`

  - `BetaThinkingConfigBetweenTools object`

    - `type: "between_tools"`

  - `BetaThinkingConfigAdaptive object`

    - `type: "adaptive"`

    - `block_binding: optional BetaThinkingBlockBinding or null`

      Controls for block binding: what happens when a thinking block that this request sends back fails the conversation check. If the value is `null`, absent, or an empty object, every default applies.

    - `display: optional "summarized" or "omitted" or "updates" or "titles" or null`

      Controls how thinking content appears in the response. When set to `summarized`, thinking is returned normally. When set to `omitted`, thinking content is redacted but a signature is returned for multi-turn continuity. The default depends on the model; see [Controlling thinking display](https://platform.claude.com/docs/en/build-with-claude/thinking?sdk=http#controlling-thinking-display).

      - `"summarized"`

      - `"omitted"`

      - `"updates"`

      - `"titles"`

- `tool_choice: optional BetaToolChoice`

  How the model should use the provided tools. The model can use a specific tool, use any available tool, decide by itself, or not use tools at all.

  - `BetaToolChoiceAuto object`

    The model will automatically decide whether to use tools.

    - `type: "auto"`

    - `disable_parallel_tool_use: optional boolean`

      Whether to disable parallel tool use.

      Defaults to `false`. If set to `true`, the model will output at most one tool use.

  - `BetaToolChoiceAny object`

    The model will use any available tools.

    - `type: "any"`

    - `disable_parallel_tool_use: optional boolean`

      Whether to disable parallel tool use.

      Defaults to `false`. If set to `true`, the model will output exactly one tool use.

  - `BetaToolChoiceTool object`

    The model will use the tool specified by `tool_choice.name`.

    - `type: "tool"`

    - `name: string`

      The name of the tool to use.

    - `disable_parallel_tool_use: optional boolean`

      Whether to disable parallel tool use.

      Defaults to `false`. If set to `true`, the model will output exactly one tool use.

  - `BetaToolChoiceNone object`

    The model will not be allowed to use tools.

    - `type: "none"`

- `tools: optional array of BetaTool or BetaToolBash20241022 or BetaToolBash20250124 or 26 more`

  Definitions of tools that the model may use.

  If you include `tools` in your API request, the model may return `tool_use` content blocks that represent its use of those tools. You can run those tools with the input the model generated and optionally return the results to the model in `tool_result` content blocks.

  There are two types of tools: **client tools** and **server tools**. The behavior described below applies to client tools. For [server tools](https://platform.claude.com/docs/en/agents-and-tools/tool-use/server-tools?sdk=http), see each tool's documentation, since each has its own behavior (e.g., the [web search tool](https://platform.claude.com/docs/en/agents-and-tools/tool-use/web-search-tool?sdk=http)).

  Each tool definition includes:

  * `name`: Name of the tool.
  * `description`: Optional, but strongly recommended, description of the tool.
  * `input_schema`: [JSON schema](https://json-schema.org/draft/2020-12) for the tool `input` shape that the model will produce in `tool_use` output content blocks.

  For example, if you defined `tools` as:

  ```json
  [
    {
      "name": "get_stock_price",
      "description": "Get the current stock price for a given ticker symbol.",
      "input_schema": {
        "type": "object",
        "properties": {
          "ticker": {
            "type": "string",
            "description": "The stock ticker symbol, e.g. AAPL for Apple Inc."
          }
        },
        "required": ["ticker"]
      }
    }
  ]
  ```

  And then asked the model "What's the S&P 500 at today?", the model might produce `tool_use` content blocks in the response like this:

  ```json
  [
    {
      "type": "tool_use",
      "id": "toolu_01D7FLrfh4GYq7yT1ULFeyMV",
      "name": "get_stock_price",
      "input": { "ticker": "^GSPC" }
    }
  ]
  ```

  You might then run your `get_stock_price` tool with `{"ticker": "^GSPC"}` as input and return the following to the model in a subsequent `user` message:

  ```json
  [
    {
      "type": "tool_result",
      "tool_use_id": "toolu_01D7FLrfh4GYq7yT1ULFeyMV",
      "content": "259.75 USD"
    }
  ]
  ```

  Use tools for workflows that run client-side tools and functions, or more generally whenever you want the model to produce output with a particular JSON structure.

  See our [guide](https://platform.claude.com/docs/en/agents-and-tools/tool-use/overview?sdk=http) for more details.

  - `BetaTool object`

  - `BetaToolBash20241022 object`

  - `BetaToolBash20250124 object`

  - `BetaCodeExecutionTool20250522 object`

  - `BetaCodeExecutionTool20250825 object`

  - `BetaCodeExecutionTool20260120 object`

    A `tools` entry for the code execution tool, version `code_execution_20260120`. It adds REPL state persistence to version `code_execution_20250825`.

    REPL state persistence applies with programmatic tool calling. With it, the Python interpreter state, such as variable bindings, persists across requests that reuse the container.

    See the [code execution tool guide](https://platform.claude.com/docs/en/agents-and-tools/tool-use/code-execution-tool?sdk=http#tool-versions) to learn what each tool version adds.

  - `BetaCodeExecutionTool20260521 object`

    Code execution tool with REPL state persistence.

  - `BetaBrowserToolset20260801 object`

    The browser toolset: a single `tools[]` entry (carrying no
    `name`) that declares the browser tool family. The model is served
    the family's tool with any members disabled via `configs` removed
    from its schema.

  - `BetaToolComputerUse20241022 object`

  - `BetaMemoryTool20250818 object`

  - `BetaToolComputerUse20250124 object`

  - `BetaToolTextEditor20241022 object`

  - `BetaToolComputerUse20251124 object`

  - `BetaComputerToolset20260801 object`

    The computer toolset: a single `tools[]` entry (carrying no
    `name`) that declares the computer tool family. The model is
    served the family's tool with any members disabled via `configs`
    removed from its schema. Every member is enabled by default, zoom
    included. The single-tool options `display_number` and
    `enable_zoom` are not fields of a toolset entry, which carries only
    `type`, `configs`, and `cache_control`. Zoom is controlled
    via `configs.zoom.enabled`.

  - `BetaToolTextEditor20250124 object`

  - `BetaToolTextEditor20250429 object`

  - `BetaToolTextEditor20250728 object`

  - `BetaWebSearchTool20250305 object`

  - `BetaWebFetchTool20250910 object`

  - `BetaWebSearchTool20260209 object`

  - `BetaWebFetchTool20260209 object`

  - `BetaWebFetchTool20260309 object`

    Web fetch tool with a `use_cache` parameter for bypassing cached content.

  - `BetaWebSearchTool20260318 object`

  - `BetaWebFetchTool20260318 object`

  - `BetaAdvisorTool20260301 object`

  - `BetaToolSearchToolBM25_20251119 object`

  - `BetaToolSearchToolRegex20251119 object`

  - `BetaMCPToolset object`

    Configuration for a group of tools from an MCP server.

    Sets `enabled` and `defer_loading` for all tools from an MCP server,
    with optional per-tool overrides.

  - `BetaWaitTool20261101 object`

    The tool that the model calls when it has nothing to do until a running
    tool call has a result.

    Declare it from the first request of a conversation, so that `tools` does not
    change midway. A request must declare it once `messages` holds a `tool_result`
    whose `status` is `running`, or a later result for the same call.

    The API does not wait. After a `wait` call, send your next request when a
    result is ready, or when any `timeout_seconds` in the `wait` call's input or
    your `max_wait_seconds` has passed. In that request, answer the `wait` call
    with a `tool_result` of its own, and send each ready result as a `tool_result`
    with the `tool_use_id` of the call that it belongs to.

- `output_format: optional BetaJSONOutputFormat or null`

  **Deprecated**: Use `output_config.format` instead. This parameter will be removed in a future release.

  A schema that specifies Claude's output format in responses. `output_config.format` replaces this parameter. See [structured outputs](https://platform.claude.com/docs/en/build-with-claude/structured-outputs?sdk=http).
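
Moving a request body off the deprecated `output_format` parameter might look like the following sketch. The helper `migrate_output_format` and the sample schema are hypothetical, and letting an existing `output_config.format` win is an assumption made for this example.

```python
def migrate_output_format(body):
    """Hypothetical helper: move output_format into output_config.format."""
    migrated = dict(body)  # Shallow copy so the caller's body is unchanged.
    fmt = migrated.pop("output_format", None)
    if fmt is not None:
        config = dict(migrated.get("output_config") or {})
        # Assumption: keep an existing output_config.format if both are set.
        config.setdefault("format", fmt)
        migrated["output_config"] = config
    return migrated


old_body = {
    "output_config": {"effort": "low"},
    # Hypothetical schema, for illustration only.
    "output_format": {"type": "json_schema", "schema": {"type": "object"}},
}
new_body = migrate_output_format(old_body)
```

Other `output_config` fields, such as `effort`, are preserved.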
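
The `tools` and `tool_choice` parameters can be combined into a token counting request along these lines. This is a minimal sketch: `MODEL_ID` is a placeholder, and both helper functions are hypothetical.

```python
import json
import os
import urllib.request

BASE_URL = "https://api.anthropic.com"


def build_count_request(body, api_key):
    """Hypothetical helper: build (but do not send) the HTTP request."""
    return urllib.request.Request(
        BASE_URL + "/v1/messages/count_tokens",
        data=json.dumps(body).encode("utf-8"),
        headers={
            "content-type": "application/json",
            "Authorization": "Bearer " + api_key,
            "anthropic-version": "2026-10-21",
        },
        method="POST",
    )


def count_tokens(body):
    """Hypothetical helper: send the request and return input_tokens."""
    request = build_count_request(body, os.environ["ANTHROPIC_API_KEY"])
    with urllib.request.urlopen(request) as response:
        return json.load(response)["input_tokens"]


body = {
    "model": "MODEL_ID",  # Placeholder: replace with a real model ID.
    "messages": [{"role": "user", "content": "What's the S&P 500 at today?"}],
    "tools": [{
        "name": "get_stock_price",
        "description": "Get the current stock price for a given ticker symbol.",
        "input_schema": {
            "type": "object",
            "properties": {"ticker": {"type": "string"}},
            "required": ["ticker"],
        },
    }],
    # Force the model to use this specific tool.
    "tool_choice": {"type": "tool", "name": "get_stock_price"},
}
```

Calling `count_tokens(body)` with and without the tool fields is one way to estimate how many tokens tool use adds to the request.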
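
The way an `mcp_toolset` layers `configs` over `default_config`, and pins `tools` from an earlier `mcp_tool_listing` block, can be sketched as follows. The server name, tool name, and both helpers are hypothetical, and the baseline values used when neither level sets a field are assumptions.

```python
def resolve_tool_config(toolset, tool_name):
    """Hypothetical helper: merge toolset defaults with one tool's override."""
    # Assumption: baseline values when neither level sets a field.
    resolved = {"enabled": True, "defer_loading": False}
    resolved.update(toolset.get("default_config") or {})
    resolved.update((toolset.get("configs") or {}).get(tool_name, {}))
    return resolved


def pin_listing(toolset, listing_block):
    """Hypothetical helper: copy tools from an mcp_tool_listing block."""
    if listing_block["mcp_server_name"] != toolset["mcp_server_name"]:
        raise ValueError("listing belongs to a different MCP server")
    return {**toolset, "tools": listing_block["tools"]}


# Hypothetical server and tool names.
toolset = {
    "type": "mcp_toolset",
    "mcp_server_name": "example-docs",
    "default_config": {"enabled": False},  # Disable every tool by default.
    "configs": {"search": {"enabled": True}},  # Re-enable a single tool.
}
listing = {
    "type": "mcp_tool_listing",
    "mcp_server_name": "example-docs",
    "tools": [{"name": "search", "input_schema": {"type": "object"}}],
}
pinned = pin_listing(toolset, listing)
```

Disabling tools in `default_config` and enabling a few in `configs` acts as an allowlist.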
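
Because the API does not wait after a `wait` call, your code decides when to send the next request and what it holds. A minimal sketch, assuming `timeout_seconds` is a top-level key of the call's input; the helpers, the IDs, and the text of the `wait` result are hypothetical.

```python
def wait_limit(wait_input, max_wait_seconds):
    """Hypothetical helper: seconds until the earliest limit, or None."""
    # Assumption: timeout_seconds is a top-level key of the input.
    candidates = (wait_input.get("timeout_seconds"), max_wait_seconds)
    limits = [seconds for seconds in candidates if seconds is not None]
    return min(limits) if limits else None


def build_followup(wait_call, ready_results):
    """Hypothetical helper: answer the wait call and attach ready results."""
    content = [{
        "type": "tool_result",
        "tool_use_id": wait_call["id"],
        "content": "Wait ended.",  # Hypothetical text.
    }]
    # Each result carries the ID of the call that produced it.
    for tool_use_id, output in ready_results.items():
        content.append({
            "type": "tool_result",
            "tool_use_id": tool_use_id,
            "content": output,
        })
    return {"role": "user", "content": content}


# Hypothetical IDs and output.
wait_call = {
    "type": "tool_use",
    "id": "toolu_wait",
    "name": "wait",
    "input": {"timeout_seconds": 30},
}
limit = wait_limit(wait_call["input"], max_wait_seconds=600)  # 30
followup = build_followup(wait_call, {"toolu_build": "Build succeeded."})
```

If the limit passes before any result is ready, `ready_results` is empty and the turn answers only the `wait` call.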
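
The `clear_at` rule for system messages can be modeled locally to see which messages the model is shown. This sketch only approximates the server's behavior as described for that field; `visible_messages` and the message text are hypothetical.

```python
def visible_messages(messages):
    """Hypothetical local model of which messages the model is shown."""
    visible = []
    for index, message in enumerate(messages):
        # A system message expires once any later user message exists.
        expired = (
            message["role"] == "system"
            and message.get("clear_at") == "next_user_message"
            and any(m["role"] == "user" for m in messages[index + 1:])
        )
        if not expired:
            visible.append(message)
    return visible


# Hypothetical conversation.
messages = [
    {"role": "user", "content": "Summarize the report."},
    {"role": "system", "content": "Be brief.", "clear_at": "next_user_message"},
    {"role": "assistant", "content": "Revenue rose."},
    {"role": "user", "content": "Now give the details."},
]
first_turn = visible_messages(messages[:2])  # System message is shown.
second_turn = visible_messages(messages)  # System message is hidden.
```

The filter is only for reasoning about visibility: the request itself still sends the system message unchanged.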
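
A `context_management` value that clears old tool uses might be assembled like this. The thresholds, the excluded tool name, the `MODEL_ID` placeholder, and the helper are hypothetical; the guard reflects the rule that `compaction` cannot be combined with `context_management`.

```python
def with_context_management(body, edits):
    """Hypothetical helper: return a copy of body with the edits attached."""
    if body.get("compaction") is not None:
        raise ValueError("compaction cannot be combined with context_management")
    return {**body, "context_management": {"edits": edits}}


# Hypothetical thresholds, chosen only for illustration.
clear_tool_uses = {
    "type": "clear_tool_uses_20250919",
    "trigger": {"type": "input_tokens", "value": 50_000},
    "keep": {"type": "tool_uses", "value": 3},
    # Leave the context alone unless at least this many tokens can be removed.
    "clear_at_least": {"type": "input_tokens", "value": 5_000},
    "exclude_tools": ["example_memory_tool"],  # Hypothetical tool name.
}

body = with_context_management(
    {
        "model": "MODEL_ID",  # Placeholder: replace with a real model ID.
        "messages": [{"role": "user", "content": "Hello"}],
    },
    [clear_tool_uses],
)
```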
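
With client-side compaction, `output_config.task_budget.remaining` has to be tracked by your code. One possible approach, assuming you record the tokens spent in each earlier context yourself; the helper and the numbers are hypothetical.

```python
def task_budget(total, used_per_context):
    """Hypothetical helper: build a task_budget value for the next request."""
    if total < 1024:
        raise ValueError("total must be at least 1024")
    # Assumption: usage is the sum of tokens spent in earlier contexts.
    # Clamp at 0 because remaining has a minimum of 0.
    remaining = max(total - sum(used_per_context), 0)
    return {"type": "tokens", "total": total, "remaining": remaining}


# Hypothetical usage: 100,000 - (30,000 + 25,000) = 45,000 tokens remain.
output_config = {"task_budget": task_budget(100_000, [30_000, 25_000])}
```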
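
The two constraints on `thinking.budget_tokens` can be checked before a request is sent. In this sketch, `manual_thinking` is a hypothetical helper, and `max_tokens` is assumed to be the value you plan to send when you create the Message.

```python
MIN_BUDGET_TOKENS = 1024


def manual_thinking(budget_tokens, max_tokens):
    """Hypothetical helper: build a manual extended thinking config."""
    if budget_tokens < MIN_BUDGET_TOKENS:
        raise ValueError("budget_tokens must be at least 1024")
    # Assumption: max_tokens comes from the Message request you plan to send.
    if budget_tokens >= max_tokens:
        raise ValueError("budget_tokens must be less than max_tokens")
    return {"type": "enabled", "budget_tokens": budget_tokens}


thinking = manual_thinking(budget_tokens=2048, max_tokens=4096)
```

With `{"type": "adaptive"}` there is no budget to validate, but which types are accepted depends on the model.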

## Returns

- `BetaMessageTokensCount object`

  - `context_management: BetaCountTokensContextManagementResponse or null`

    Information about context management applied to the message.

    - `original_input_tokens: number`

      The original token count before context management was applied.

  - `input_tokens: number`

    The total number of tokens across the provided list of messages, system prompt, and tools.
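
The two counts together indicate how much context management removed. A minimal sketch, assuming `input_tokens` is the count after context management is applied; the helper and the sample numbers are hypothetical, not real output.

```python
def tokens_removed(count):
    """Hypothetical helper: tokens removed by context management."""
    context_management = count.get("context_management")
    if context_management is None:
        return 0  # No context management information was returned.
    # Assumption: input_tokens is the count after the edits are applied.
    return context_management["original_input_tokens"] - count["input_tokens"]


# Hypothetical response body, for illustration only.
count = {
    "input_tokens": 25_000,
    "context_management": {"original_input_tokens": 70_000},
}
removed = tokens_removed(count)  # 45000
```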

## Errors

Any method can also return the general [HTTP errors](https://platform.claude.com/docs/en/api/errors?sdk=http).

Each code below is the value of `error.details.error_code` in the response body.
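
Reading that field might look like the following sketch. The helper and the sample body are hypothetical, and it assumes that some error responses carry no `details` object.

```python
import json


def error_code(response_text):
    """Hypothetical helper: return error.details.error_code, or None."""
    body = json.loads(response_text)
    # Assumption: error or details may be missing or null.
    details = (body.get("error") or {}).get("details") or {}
    return details.get("error_code")


# Hypothetical, trimmed response body.
sample = '{"error": {"details": {"error_code": "compaction_block_ambiguous"}}}'
code = error_code(sample)  # "compaction_block_ambiguous"
```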

- `available_tools_limit_exceeded` (HTTP status 400)

  The tools available after a message exceed a limit on their number or their size.

- `claude_code_key_creator_not_member` (HTTP status 400)

  The API key belongs to the Claude Code workspace, and the user who created it is no longer a member of the organization or of that workspace.

- `compaction_block_ambiguous` (HTTP status 400)

  `messages` holds more than one `compaction` block with content. Send only the block the conversation returned last.

- `compaction_block_misplaced` (HTTP status 400)

  The `compaction` block is not the first block of the conversation, or is in a `system` message.

- `compaction_content_mismatch` (HTTP status 400)

  The `compaction` block's `content` differs from the text its `signature` recorded.

- `compaction_nothing_to_summarize` (HTTP status 400)

  `messages` holds no `user` or `assistant` content to summarize or adopt.

- `compaction_signature_invalid` (HTTP status 400)

  The `compaction` block's `signature` does not verify.

- `compaction_tool_changes_mismatch` (HTTP status 400)

  The `compaction` block's `tool_changes` differs from what was returned with the block.

- `document_text_limit_exceeded` (HTTP status 400)

  The request's PDFs hold too much text, or its cited documents and web search results could be split into too many sentences. Send less text.

- `mcp_server_name_invalid` (HTTP status 400)

  The model does not accept an MCP server name used in the request, either in `mcp_servers` or in an `mcp_tool_use` block. Rename the server everywhere it appears in the request, then retry.

- `media_processing_failed` (HTTP status 400)

  The content of one or more images or documents in the request is corrupt, is not a file type that the block accepts, or cannot be rendered. Replace or remove each block listed in `paths`, then retry. Token counting stops at the first PDF that fails, in which case the error lists only that block.

- `organization_on_hold` (HTTP status 400)

  Anthropic has disabled the organization for trust and safety reasons. An organization disabled for any other reason, such as billing, does not get this code. `appeal_url`, when present, is where the organization can appeal.

- `organization_url_fetch_disabled` (HTTP status 400)

  Anthropic has turned off URL image and document sources, the `web_fetch` tool, and `mcp_servers` for the organization, so the request cannot use them.

- `request_body_encoding_invalid` (HTTP status 400)

  The request body is not valid for its `Content-Encoding`.

- `request_body_encoding_unsupported` (HTTP status 400)

  The request's `Content-Encoding` is not supported.

- `request_json_values_limit_exceeded` (HTTP status 400)

  The request body holds more JSON values than the limit allows. Each string, number, boolean, null, array, and object counts, at any depth; object keys do not. Send a request with fewer values.

- `resumption_request_changed` (HTTP status 400)

  The request differs from the paused request in a field that must stay the same, or the blocks you appended are not the complete blocks returned before the pause. The error message names the first field that differs. Send the same value, or the complete blocks.

- `resumption_token_invalid` (HTTP status 400)

  `resumption.token` is malformed or was not issued by Anthropic. Send the token from the paused response, unchanged.

- `resumption_token_required` (HTTP status 400)

  With `resumption` enabled, only a token can continue this response. Send the token from the paused response. If it has no token, start a new turn or disable `resumption`.

- `resumption_token_unusable` (HTTP status 400)

  The request could not continue from `resumption.token`. To start a new turn, remove the token and the blocks you appended, or, if you are on a Thread, create a new Thread.

- `tool_name_conflict` (HTTP status 400)

  A tool made available in `messages` uses a name already held by an available tool of another kind or from another MCP server.

- `tool_reference_unresolved` (HTTP status 400)

  A tool change or MCP tool listing references a tool or MCP server that is not defined at that position in the conversation.

- `organization_mcp_servers_disabled` (HTTP status 403)

  An admin of the organization has turned off MCP servers in the Console, so the request cannot use `mcp_servers`.

- `organization_media_urls_disabled` (HTTP status 403)

  An admin of the organization has turned off URL sources in the Console, so the request cannot provide an image or document by URL.

- `request_body_too_large_after_decoding` (HTTP status 413)

  The compressed request body exceeds the request size limit once decoded.

- `enforced_spend_limit_reached` (HTTP status 429)

  The organization has crossed the monthly API usage threshold of its API tier.

- `compaction_unavailable` (HTTP status 529)

  The compaction could not be completed for a transient server reason. Retry the request.

- `resumption_token_check_unavailable` (HTTP status 529)

  The server temporarily cannot check `resumption.token`. The token stays usable. Send the same request again.
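
The counting rule under `request_json_values_limit_exceeded` can be approximated locally before sending a large body. This is a sketch, assuming the input is valid JSON and that the top-level object counts as one value. The helper name `count_json_values` is hypothetical, and the limit itself is not stated on this page.

```bash
# Hypothetical helper: count JSON values at any depth, excluding object keys.
# Step 1: collapse every string literal to the marker S.
# Step 2: drop markers followed by a colon, since those are object keys.
# Step 3: count objects, arrays, strings, literals, and numbers.
# Assumption: the top-level object counts as one value.
count_json_values() {
  printf '%s' "$1" | tr -d '\n' |
    sed -E 's/"([^"\\]|\\.)*"/S/g; s/S[[:space:]]*://g' |
    grep -oE '[{[]|S|true|false|null|-?[0-9][0-9.eE+-]*' |
    wc -l | tr -d ' '
}

request='{"model":"claude-opus-5-5","messages":[{"role":"user","content":"Hello, world"}]}'

# Two objects, one array, and three strings.
count_json_values "$request"  # prints 6
```

Where `jq` is installed, `jq '[..] | length'` should give the same count.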

## Example

```bash
# Requires ANTHROPIC_API_KEY to be set.
curl https://api.anthropic.com/v1/messages/count_tokens \
    -H 'Content-Type: application/json' \
    -H 'anthropic-version: 2026-10-21' \
    -H "Authorization: Bearer $ANTHROPIC_API_KEY" \
    -d '{
          "messages": [
            {
              "content": "Hello, world",
              "role": "user"
            }
          ],
          "model": "claude-opus-5-5",
          "system": [
            {
              "text": "Today'\''s date is 2024-06-01.",
              "type": "text"
            }
          ],
          "thinking": {
            "type": "adaptive"
          },
          "tools": [
            {
              "input_schema": {
                "type": "object",
                "properties": {
                  "location": {
                    "description": "The city and state, e.g. San Francisco, CA",
                    "type": "string"
                  },
                  "unit": {
                    "description": "Unit for the output - one of (celsius, fahrenheit)",
                    "type": "string"
                  }
                },
                "required": [
                  "location"
                ]
              },
              "name": "name"
            }
          ]
        }'
```

### Response (200)

```json
{
  "context_management": {
    "original_input_tokens": 0
  },
  "input_tokens": 2095
}
```

## Example (Amazon Bedrock)

```bash
# Signs the request with AWS SigV4; --aws-sigv4 requires curl 7.75.0 or later.
curl "https://bedrock-mantle.$AWS_REGION.api.aws/anthropic/v1/messages/count_tokens" \
    -H 'Content-Type: application/json' \
    -H 'anthropic-version: 2026-10-21' \
    --aws-sigv4 "aws:amz:$AWS_REGION:bedrock-mantle" \
    --user "$AWS_ACCESS_KEY_ID:$AWS_SECRET_ACCESS_KEY" \
    -H "x-amz-security-token: $AWS_SESSION_TOKEN" \
    -d '{
          "messages": [
            {
              "content": "Hello, world",
              "role": "user"
            }
          ],
          "model": "anthropic.claude-opus-5-5",
          "system": [
            {
              "text": "Today'\''s date is 2024-06-01.",
              "type": "text"
            }
          ],
          "thinking": {
            "type": "adaptive"
          },
          "tools": [
            {
              "input_schema": {
                "type": "object",
                "properties": {
                  "location": {
                    "description": "The city and state, e.g. San Francisco, CA",
                    "type": "string"
                  },
                  "unit": {
                    "description": "Unit for the output - one of (celsius, fahrenheit)",
                    "type": "string"
                  }
                },
                "required": [
                  "location"
                ]
              },
              "name": "name"
            }
          ]
        }'
```

## Example (Claude Platform on AWS)

```bash
# Signs the request with AWS SigV4; --aws-sigv4 requires curl 7.75.0 or later.
curl "https://aws-external-anthropic.$AWS_REGION.api.aws/v1/messages/count_tokens" \
    -H 'Content-Type: application/json' \
    -H 'anthropic-version: 2026-10-21' \
    --aws-sigv4 "aws:amz:$AWS_REGION:aws-external-anthropic" \
    --user "$AWS_ACCESS_KEY_ID:$AWS_SECRET_ACCESS_KEY" \
    -H "x-amz-security-token: $AWS_SESSION_TOKEN" \
    -H "anthropic-workspace-id: $ANTHROPIC_AWS_WORKSPACE_ID" \
    -d '{
          "messages": [
            {
              "content": "Hello, world",
              "role": "user"
            }
          ],
          "model": "claude-opus-5-5",
          "system": [
            {
              "text": "Today'\''s date is 2024-06-01.",
              "type": "text"
            }
          ],
          "thinking": {
            "type": "adaptive"
          },
          "tools": [
            {
              "input_schema": {
                "type": "object",
                "properties": {
                  "location": {
                    "description": "The city and state, e.g. San Francisco, CA",
                    "type": "string"
                  },
                  "unit": {
                    "description": "Unit for the output - one of (celsius, fahrenheit)",
                    "type": "string"
                  }
                },
                "required": [
                  "location"
                ]
              },
              "name": "name"
            }
          ]
        }'
```

## Example (Google Cloud, Anthropic managed)

```bash
# Authenticates with an access token from Application Default Credentials.
curl "https://claude.googleapis.com/v1/projects/$ANTHROPIC_GOOGLE_CLOUD_PROJECT/locations/global/workspaces/$ANTHROPIC_GOOGLE_CLOUD_WORKSPACE_ID/invoke/v1/messages/count_tokens" \
    -H 'Content-Type: application/json' \
    -H 'anthropic-version: 2026-10-21' \
    -H "Authorization: Bearer $(gcloud auth application-default print-access-token)" \
    -d '{
          "messages": [
            {
              "content": "Hello, world",
              "role": "user"
            }
          ],
          "model": "claude-opus-5-5",
          "system": [
            {
              "text": "Today'\''s date is 2024-06-01.",
              "type": "text"
            }
          ],
          "thinking": {
            "type": "adaptive"
          },
          "tools": [
            {
              "input_schema": {
                "type": "object",
                "properties": {
                  "location": {
                    "description": "The city and state, e.g. San Francisco, CA",
                    "type": "string"
                  },
                  "unit": {
                    "description": "Unit for the output - one of (celsius, fahrenheit)",
                    "type": "string"
                  }
                },
                "required": [
                  "location"
                ]
              },
              "name": "name"
            }
          ]
        }'
```

## Example (Microsoft Foundry)

```bash
# Requires ANTHROPIC_FOUNDRY_RESOURCE and ANTHROPIC_FOUNDRY_API_KEY to be set.
curl "https://$ANTHROPIC_FOUNDRY_RESOURCE.services.ai.azure.com/anthropic/v1/messages/count_tokens" \
    -H 'Content-Type: application/json' \
    -H 'anthropic-version: 2026-10-21' \
    -H "api-key: $ANTHROPIC_FOUNDRY_API_KEY" \
    -d '{
          "messages": [
            {
              "content": "Hello, world",
              "role": "user"
            }
          ],
          "model": "claude-opus-5-5",
          "system": [
            {
              "text": "Today'\''s date is 2024-06-01.",
              "type": "text"
            }
          ],
          "thinking": {
            "type": "adaptive"
          },
          "tools": [
            {
              "input_schema": {
                "type": "object",
                "properties": {
                  "location": {
                    "description": "The city and state, e.g. San Francisco, CA",
                    "type": "string"
                  },
                  "unit": {
                    "description": "Unit for the output - one of (celsius, fahrenheit)",
                    "type": "string"
                  }
                },
                "required": [
                  "location"
                ]
              },
              "name": "name"
            }
          ]
        }'
```

## Example (Google Cloud, Google managed)

```bash
# The API version goes in the body as anthropic_version instead of in a header.
curl "https://aiplatform.googleapis.com/v1/projects/$ANTHROPIC_VERTEX_PROJECT_ID/locations/global/publishers/anthropic/models/count-tokens:rawPredict" \
    -H 'Content-Type: application/json' \
    -H "Authorization: Bearer $(gcloud auth application-default print-access-token)" \
    -d '{
          "anthropic_version": "2026-10-21",
          "model": "claude-opus-5-5",
          "messages": [
            {
              "content": "Hello, world",
              "role": "user"
            }
          ],
          "system": [
            {
              "text": "Today'\''s date is 2024-06-01.",
              "type": "text"
            }
          ],
          "thinking": {
            "type": "adaptive"
          },
          "tools": [
            {
              "input_schema": {
                "type": "object",
                "properties": {
                  "location": {
                    "description": "The city and state, e.g. San Francisco, CA",
                    "type": "string"
                  },
                  "unit": {
                    "description": "Unit for the output - one of (celsius, fahrenheit)",
                    "type": "string"
                  }
                },
                "required": [
                  "location"
                ]
              },
              "name": "name"
            }
          ]
        }'
```