---
title: Create a Credential
url: https://platform.claude.com/docs/en/api/beta/vaults/credentials/create
---

# Create a Credential

**POST** `/v1/vaults/{vault_id}/credentials`

Creates a credential in the specified vault.

## Path parameters

- `vault_id: string`

  Identifier of the vault to create the credential in.

## Headers

- `"anthropic-version": optional string`

  The version of the Claude API you want to use.

  Read more about [versioning and the version history](https://platform.claude.com/docs/en/api/versioning?sdk=http).

- `"anthropic-beta": optional array of AnthropicBeta`

  This endpoint is in beta: requests must send `managed-agents-2026-04-01` in this header.

  - `string`

  - `"computer-use-2024-10-22"`

  - `"computer-use-2025-01-24"`

  - `"output-128k-2025-02-19"`

  - `"mcp-client-2025-04-04"`

  - `"mcp-client-2025-11-20"`

  - `"dev-full-thinking-2025-05-14"`

  - `"interleaved-thinking-2025-05-14"`

  - `"code-execution-2025-05-22"`

  - `"context-1m-2025-08-07"`

  - `"context-management-2025-06-27"`

  - `"model-context-window-exceeded-2025-08-26"`

  - `"fast-mode-2026-02-01"`

  - `"output-300k-2026-03-24"`

  - `"user-profiles-2026-03-24"`

  - `"user-profiles-2026-08-18"`

  - `"user-profiles-2026-09-04"`

  - `"advisor-tool-2026-03-01"`

  - `"managed-agents-2026-04-01"`

  - `"dreaming-2026-04-21"`

  - `"thinking-token-count-2026-05-13"`

  - `"server-side-fallback-2026-06-01"`

  - `"server-side-fallback-2026-07-01"`

  - `"fallback-credit-2026-06-01"`

  - `"fallback-credit-2026-07-01"`

  - `"agent-memory-2026-07-22"`

  - `"mid-conversation-tool-changes-2026-07-01"`

  - `"compact-2026-01-12"`

  - `"computer-use-2025-11-24"`

  - `"mcp-tunnels-2026-06-22"`

  - `"structured-outputs-2025-11-13"`

  - `"task-budgets-2026-03-13"`

  - `"thinking-display-updates-2026-08-18"`

  - `"mid-conversation-output-config-2026-07-01"`

  - `"thinking-binding-controls-2026-08-01"`

  - `"mid-conversation-system-clear-at-2026-08-21"`

  - `"compact-2026-09-04"`

  - `"inline-tools-2026-09-15"`

  - `"mcp-client-2026-09-15"`

  - `"ce-plugins-2026-09-01"`

  - `"spend-limit-reads-2026-09-26"`

  - `"telemetry-destinations-2026-08-11"`

  - `"webhooks-2026-10-07"`

  - `"admin-user-sign-out-2026-10-08"`

  - `"message-threads-2026-08-12"`

  - `"analytics-usage-cost-2026-08-24"`

  - `"experimental-claude-tag-2026-10-21"`

  - `"admin-ip-allowlist-2026-10-22"`

  - `"ce-claude-code-managed-settings-2026-10-06"`

  - `"ce-connectors-2026-09-16"`

  - `"ce-project-tags-2026-10-09"`

  - `"efs-2026-10-01"`

  - `"google-managed-data-controls-2026-09-01"`

  - `"mcp-client-2026-11-21"`

  - `"platform-efs-attestation-2026-11-05"`

  - `"resumption-2026-10-08"`

  - `"thinking-display-titles-2026-12-01"`

  - `"user-profiles-billing-2026-10-01"`

- `"anthropic-workspace-id": optional string`

  Optional header to select the Workspace for this request. The value is a Workspace ID (for example, `wrkspc_011CZkZaBF1tNoB5wlCeusgy`).

  Only needed when the credentials that authenticate the request can act on more than one Workspace. If they belong to a specific Workspace, you can omit the header; if you send it, it must match that Workspace.
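
As a minimal sketch of how these headers fit together, the script below always emits the version and beta headers and adds `anthropic-workspace-id` only when a Workspace ID is set. The `print_headers` helper is a hypothetical name; the version value is the one used in this page's examples. Authentication headers are left out because they differ by platform.

```bash
# Hypothetical helper: print one request header per line.
print_headers() {
  printf '%s\n' 'Content-Type: application/json'
  printf '%s\n' 'anthropic-version: 2026-10-21'
  # Required while the endpoint is in beta.
  printf '%s\n' 'anthropic-beta: managed-agents-2026-04-01'
  # ANTHROPIC_WORKSPACE_ID is a variable you set yourself.
  # The header is skipped when the variable is unset or empty.
  if [ -n "${ANTHROPIC_WORKSPACE_ID:-}" ]; then
    printf 'anthropic-workspace-id: %s\n' "$ANTHROPIC_WORKSPACE_ID"
  fi
}

print_headers
```

With curl 7.55.0 or later, you can write the output to a file (`print_headers > headers.txt`) and pass it with `-H @headers.txt`.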

## Body parameters

- `auth: BetaManagedAgentsMCPOAuthCreateParams or BetaManagedAgentsStaticBearerCreateParams or BetaManagedAgentsEnvironmentVariableCreateParams`

  Authentication configuration for the credential.

  - `BetaManagedAgentsMCPOAuthCreateParams object`

    Parameters for creating an MCP OAuth credential.

    - `type: "mcp_oauth"`

    - `access_token: string`

      The OAuth access token to send to the MCP server.

      minLength: 1, maxLength: 8192, pattern: `^[^\x00-\x1f\x7f]*$`

    - `mcp_server_url: string`

      URL of the MCP server this credential authenticates against.

      minLength: 1, maxLength: 2047

    - `expires_at: optional string or null`

      When `access_token` expires, in RFC 3339 format.

      Must be in the future.

      format: date-time

    - `refresh: optional BetaManagedAgentsMCPOAuthRefreshParams or null`

      Refresh token configuration, if the credential supports token refresh.

      - `client_id: string`

        The OAuth client ID to use when refreshing the access token. It can't be changed after the credential is created.

        minLength: 1, maxLength: 1024

      - `refresh_token: string`

        The OAuth refresh token that the API uses to get a new access token when the current one expires.

        minLength: 1, maxLength: 8192

      - `token_endpoint: string`

        Token endpoint URL used to refresh the access token.

        minLength: 1, maxLength: 2047

      - `token_endpoint_auth: BetaManagedAgentsTokenEndpointAuthNoneParam or BetaManagedAgentsTokenEndpointAuthBasicParam or BetaManagedAgentsTokenEndpointAuthPostParam`

        How the client authenticates to `token_endpoint`.

        - `BetaManagedAgentsTokenEndpointAuthNoneParam object`

          Token endpoint requires no client authentication.

          - `type: "none"`

        - `BetaManagedAgentsTokenEndpointAuthBasicParam object`

          Token endpoint uses HTTP Basic authentication with client credentials.

          - `type: "client_secret_basic"`

          - `client_secret: string`

            The OAuth client secret, sent to `token_endpoint` with HTTP Basic authentication.

            minLength: 1, maxLength: 512

        - `BetaManagedAgentsTokenEndpointAuthPostParam object`

          Token endpoint uses POST body authentication with client credentials.

          - `type: "client_secret_post"`

          - `client_secret: string`

            The OAuth client secret, sent to `token_endpoint` in the POST body.

            minLength: 1, maxLength: 512

      - `resource: optional string or null`

        OAuth resource indicator.

        minLength: 1, maxLength: 2047

      - `scope: optional string or null`

        OAuth scope for the refresh request.

        minLength: 1, maxLength: 8192

  - `BetaManagedAgentsStaticBearerCreateParams object`

    Parameters for creating a static bearer token credential.

    - `type: "static_bearer"`

    - `token: string`

      The static bearer token to send to the MCP server, such as an API key or personal access token.

      minLength: 1, maxLength: 8192, pattern: `^[^\x00-\x1f\x7f]*$`

    - `mcp_server_url: string`

      URL of the MCP server this credential authenticates against.

      minLength: 1, maxLength: 2047

  - `BetaManagedAgentsEnvironmentVariableCreateParams object`

    Parameters for creating an environment variable credential.

    - `type: "environment_variable"`

    - `networking: BetaManagedAgentsCredentialNetworkingParams`

      Which destination hosts receive the secret value in outbound requests.

      - `BetaManagedAgentsUnrestrictedCredentialNetworkingParams object`

        Substitute the secret into requests to any host that the session's Environment network policy permits egress to. That policy is the only boundary on where the secret can be sent.

        - `type: "unrestricted"`

      - `BetaManagedAgentsLimitedCredentialNetworkingParams object`

        Substitute the secret only on requests to the listed hosts.

        - `type: "limited"`

        - `allowed_hosts: array of string`

          The destination hosts for which the credential's secret is substituted into outbound requests.

          Each entry is a bare hostname (`api.example.com`), an IPv4 address (`192.0.2.1`), or a `*.` wildcard (`*.example.com`). URLs, ports, paths, and IPv6 addresses aren't accepted. The list can have up to 16 entries.

    - `secret_name: string`

      Name of the environment variable. It can't be changed after the credential is created.

      minLength: 1, maxLength: 255, pattern: `^[A-Z_][A-Z0-9_]*$`

    - `secret_value: string`

      The secret to substitute into the agent's outbound requests. It's write-only and never returned in responses.

      minLength: 1, maxLength: 4096, pattern: `^[^\x00-\x1f\x7f]*$`

    - `injection_location: optional BetaManagedAgentsInjectionLocationParams`

      Where in the outbound request the secret value may be substituted.

      - `body: optional boolean`

        Whether to substitute the secret when its placeholder appears in the request body.

      - `header: optional boolean`

        Whether to substitute the secret when its placeholder appears in a request header value.

- `display_name: optional string or null`

  Human-readable name for the credential. Up to 255 characters.

  maxLength: 255

- `metadata: optional map[string]`

  Arbitrary key-value metadata to attach to the credential. Up to 16 pairs, with keys up to 64 characters and values up to 512 characters.
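
The `environment_variable` variant can be sketched as follows: the script checks `secret_name` against its length and pattern constraints, then prints a request body that limits substitution to header values on two hosts. The helper names (`valid_secret_name`, `env_var_body`), the variable name `EXAMPLE_API_KEY`, and the secret value are hypothetical placeholders.

```bash
# Hypothetical helper: succeed if $1 has 1 to 255 characters
# and matches ^[A-Z_][A-Z0-9_]*$.
valid_secret_name() {
  [ "${#1}" -le 255 ] || return 1
  # Characters are listed explicitly so the check doesn't depend on locale ranges.
  case $1 in
    '' | [0123456789]* | *[!ABCDEFGHIJKLMNOPQRSTUVWXYZ0123456789_]*) return 1 ;;
  esac
  return 0
}

# Hypothetical helper: print an environment_variable request body for name $1.
# Assumption: the secret value and display name are placeholders.
env_var_body() {
  if ! valid_secret_name "$1"; then
    echo "invalid secret_name: $1" >&2
    return 1
  fi
  cat <<EOF
{
  "auth": {
    "type": "environment_variable",
    "secret_name": "$1",
    "secret_value": "example_secret_value",
    "networking": {
      "type": "limited",
      "allowed_hosts": ["api.example.com", "192.0.2.1"]
    },
    "injection_location": {
      "header": true,
      "body": false
    }
  },
  "display_name": "Example environment variable credential"
}
EOF
}

env_var_body EXAMPLE_API_KEY
```

To send the body, pipe it to curl and read it from standard input with `-d @-`. A validated name is safe to interpolate directly, but a real secret may contain quotes or backslashes and should be JSON-escaped first.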

## Returns

- `BetaManagedAgentsCredential object`

  A credential stored in a vault. Sensitive fields are never returned in responses.

  - `type: "vault_credential"`

  - `id: string`

    The unique ID of the credential (`vcrd_...`).

  - `archived_at: string or null`

    When the credential was archived. Null if not archived.

    format: date-time

  - `auth: BetaManagedAgentsMCPOAuthAuthResponse or BetaManagedAgentsStaticBearerAuthResponse or BetaManagedAgentsEnvironmentVariableAuthResponse`

    Authentication configuration for this credential.

    - `BetaManagedAgentsMCPOAuthAuthResponse object`

      OAuth credential details for an MCP server.

      - `type: "mcp_oauth"`

      - `mcp_server_url: string`

        URL of the MCP server this credential authenticates against.

      - `expires_at: optional string or null`

        When the credential's access token expires, in RFC 3339 format. Absent if the expiry isn't known.

        format: date-time

      - `refresh: optional BetaManagedAgentsMCPOAuthRefreshResponse or null`

        Refresh token configuration, if the credential supports token refresh.

        - `client_id: string`

          The OAuth client ID used when refreshing the access token.

        - `token_endpoint: string`

          Token endpoint URL used to refresh the access token.

        - `token_endpoint_auth: BetaManagedAgentsTokenEndpointAuthNoneResponse or BetaManagedAgentsTokenEndpointAuthBasicResponse or BetaManagedAgentsTokenEndpointAuthPostResponse`

          How the client authenticates to `token_endpoint`.

          - `BetaManagedAgentsTokenEndpointAuthNoneResponse object`

            Token endpoint requires no client authentication.

            - `type: "none"`

          - `BetaManagedAgentsTokenEndpointAuthBasicResponse object`

            Token endpoint uses HTTP Basic authentication with client credentials.

            - `type: "client_secret_basic"`

          - `BetaManagedAgentsTokenEndpointAuthPostResponse object`

            Token endpoint uses POST body authentication with client credentials.

            - `type: "client_secret_post"`

        - `resource: optional string or null`

          OAuth resource indicator.

        - `scope: optional string or null`

          OAuth scope for the refresh request.

    - `BetaManagedAgentsStaticBearerAuthResponse object`

      Static bearer token credential details for an MCP server.

      - `type: "static_bearer"`

      - `mcp_server_url: string`

        URL of the MCP server this credential authenticates against.

    - `BetaManagedAgentsEnvironmentVariableAuthResponse object`

      Environment variable credential details. The secret value is never returned.

      - `type: "environment_variable"`

      - `injection_location: BetaManagedAgentsInjectionLocationResponse`

        Where in the outbound request the secret value is substituted.

        - `body: boolean`

          Whether the placeholder is substituted in the request body.

        - `header: boolean`

          Whether the placeholder is substituted in request header values.

      - `networking: BetaManagedAgentsUnrestrictedCredentialNetworkingResponse or BetaManagedAgentsLimitedCredentialNetworkingResponse`

        Which destination hosts receive the secret value in outbound requests.

        - `BetaManagedAgentsUnrestrictedCredentialNetworkingResponse object`

          The secret is substituted into requests to any host that the session's Environment network policy permits egress to.

          - `type: "unrestricted"`

        - `BetaManagedAgentsLimitedCredentialNetworkingResponse object`

          The secret is substituted only on requests to the listed hosts.

          - `type: "limited"`

          - `allowed_hosts: array of string`

            The destination hosts for which the credential's secret is substituted into outbound requests.

            An entry without a wildcard must match the request host exactly. A wildcard entry such as `*.example.com` matches any subdomain of `example.com` but not `example.com` itself.

      - `secret_name: string`

        Name of the environment variable.

  - `created_at: string`

    When the credential was created, in RFC 3339 format.

    format: date-time

  - `metadata: map[string]`

    Arbitrary key-value metadata attached to the credential.

  - `updated_at: string`

    When the credential was last updated, in RFC 3339 format.

    format: date-time

  - `vault_id: string`

    Identifier of the vault this credential belongs to.

  - `display_name: optional string or null`

    Human-readable name for the credential.
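
The `allowed_hosts` matching rule for `limited` networking can be sketched as a local check. The `host_allowed` helper is hypothetical and is not the service's own matcher.

```bash
# Hypothetical helper: succeed if host $1 matches any remaining argument.
host_allowed() {
  host=$1
  shift
  for entry in "$@"; do
    case $entry in
      '*.'*)
        # Drop the leading '*' to get a suffix such as ".example.com",
        # then require at least one character before that suffix.
        case $host in
          ?*"${entry#?}") return 0 ;;
        esac
        ;;
      *)
        # Entries without a wildcard must match exactly.
        if [ "$host" = "$entry" ]; then
          return 0
        fi
        ;;
    esac
  done
  return 1
}

for candidate in api.example.com example.com 192.0.2.1; do
  if host_allowed "$candidate" '*.example.com' '192.0.2.1'; then
    echo "$candidate: match"
  else
    echo "$candidate: no match"
  fi
done
# api.example.com: match
# example.com: no match
# 192.0.2.1: match
```

To cover both a domain and its subdomains, list `example.com` and `*.example.com` as separate entries.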

## Example

```bash
# Create a static bearer credential. Requires VAULT_ID and ANTHROPIC_API_KEY to be set.
curl "https://api.anthropic.com/v1/vaults/$VAULT_ID/credentials" \
    -H 'Content-Type: application/json' \
    -H 'anthropic-version: 2026-10-21' \
    -H 'anthropic-beta: managed-agents-2026-04-01' \
    -H "Authorization: Bearer $ANTHROPIC_API_KEY" \
    -d '{
          "auth": {
            "token": "bearer_exampletoken",
            "mcp_server_url": "https://example-server.modelcontextprotocol.io/sse",
            "type": "static_bearer"
          },
          "display_name": "Example credential",
          "metadata": {
            "environment": "production"
          }
        }'
```

### Response (200)

```json
{
  "id": "vcrd_011CZkZEMt8gZan2iYPQfSkw",
  "archived_at": null,
  "auth": {
    "mcp_server_url": "https://example-server.modelcontextprotocol.io/sse",
    "type": "static_bearer"
  },
  "created_at": "2026-03-15T10:00:00Z",
  "metadata": {
    "environment": "production"
  },
  "type": "vault_credential",
  "updated_at": "2026-03-15T10:00:00Z",
  "vault_id": "vlt_011CZkZDLs7fYzm1hXNPeRjv",
  "display_name": "Example credential"
}
```
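
### Request body (MCP OAuth)

The request in this example uses `static_bearer`. For an MCP server that uses OAuth, a minimal sketch of an `mcp_oauth` body with refresh configuration might look like the following. The helper names, tokens, client ID, client secret, token endpoint URL, and one-hour lifetime are hypothetical placeholders; in practice they come from your OAuth provider.

```bash
# Hypothetical helper: print the UTC time $1 seconds from now in RFC 3339 format.
# Tries GNU date first, then falls back to BSD date.
rfc3339_in() {
  t=$(( $(date +%s) + $1 ))
  date -u -d "@$t" +%Y-%m-%dT%H:%M:%SZ 2>/dev/null ||
    date -u -r "$t" +%Y-%m-%dT%H:%M:%SZ
}

# Hypothetical helper: print an mcp_oauth request body.
# Assumption: tokens, client values, token_endpoint, and the 3600-second
# lifetime are placeholders. expires_at is computed so it lies in the future.
mcp_oauth_body() {
  cat <<EOF
{
  "auth": {
    "type": "mcp_oauth",
    "access_token": "example_access_token",
    "mcp_server_url": "https://example-server.modelcontextprotocol.io/sse",
    "expires_at": "$(rfc3339_in 3600)",
    "refresh": {
      "client_id": "example_client_id",
      "refresh_token": "example_refresh_token",
      "token_endpoint": "https://auth.example.com/oauth/token",
      "token_endpoint_auth": {
        "type": "client_secret_basic",
        "client_secret": "example_client_secret"
      }
    }
  },
  "display_name": "Example OAuth credential"
}
EOF
}

mcp_oauth_body
```

To send it, pipe the output to the same curl command and replace the inline `-d '{...}'` argument with `-d @-`. For a token endpoint that requires no client authentication, use `{"type": "none"}` as `token_endpoint_auth`.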

## Example (Claude Platform on AWS)

```bash
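# Sign the request with AWS SigV4 (--aws-sigv4 requires curl 7.75.0 or later).
# x-amz-security-token carries the session token for temporary AWS credentials.
curl "https://aws-external-anthropic.$AWS_REGION.api.aws/v1/vaults/$VAULT_ID/credentials" \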
    -H 'Content-Type: application/json' \
    -H 'anthropic-version: 2026-10-21' \
    -H 'anthropic-beta: managed-agents-2026-04-01' \
    --aws-sigv4 "aws:amz:$AWS_REGION:aws-external-anthropic" \
    --user "$AWS_ACCESS_KEY_ID:$AWS_SECRET_ACCESS_KEY" \
    -H "x-amz-security-token: $AWS_SESSION_TOKEN" \
    -H "anthropic-workspace-id: $ANTHROPIC_AWS_WORKSPACE_ID" \
    -d '{
          "auth": {
            "token": "bearer_exampletoken",
            "mcp_server_url": "https://example-server.modelcontextprotocol.io/sse",
            "type": "static_bearer"
          },
          "display_name": "Example credential",
          "metadata": {
            "environment": "production"
          }
        }'
```

## Example (Google Cloud, Anthropic managed)

```bash
# Authenticate with an access token from Application Default Credentials.
curl "https://claude.googleapis.com/v1/projects/$ANTHROPIC_GOOGLE_CLOUD_PROJECT/locations/global/workspaces/$ANTHROPIC_GOOGLE_CLOUD_WORKSPACE_ID/invoke/v1/vaults/$VAULT_ID/credentials" \
    -H 'Content-Type: application/json' \
    -H 'anthropic-version: 2026-10-21' \
    -H 'anthropic-beta: managed-agents-2026-04-01' \
    -H "Authorization: Bearer $(gcloud auth application-default print-access-token)" \
    -d '{
          "auth": {
            "token": "bearer_exampletoken",
            "mcp_server_url": "https://example-server.modelcontextprotocol.io/sse",
            "type": "static_bearer"
          },
          "display_name": "Example credential",
          "metadata": {
            "environment": "production"
          }
        }'
```