---
title: Create a Dream
url: https://platform.claude.com/docs/en/api/beta/dreams/create
---

# Create a Dream

**POST** `/v1/dreams`

Start an asynchronous job that uses past sessions to produce a reorganized version of a memory store. The request returns the dream, which you poll for the result.

By default, the dream writes its result to a new memory store and doesn't change the input memory store. The response has `status` set to `pending` and an empty `outputs` array. Poll the dream until `status` is `completed`, `failed`, or `canceled`.

See the [Dreams guide](https://platform.claude.com/docs/en/managed-agents/dreams?sdk=http#create-a-dream) to learn more about creating dreams.
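
The polling step can be sketched as a loop that stops on any of the three final statuses. This is a minimal sketch, assuming a dream can be retrieved with `GET /v1/dreams/{id}` (this page doesn't document that endpoint, so confirm it first). The function names, the `POLL_INTERVAL` variable, and its 10-second default are hypothetical.

```bash
# Hypothetical helper: print the `status` value from a dream JSON on stdin.
dream_status() {
  grep -o '"status": *"[a-z]*"' | head -n 1 | cut -d '"' -f 4
}

# ASSUMPTION: GET /v1/dreams/{id} returns the dream object.
fetch_dream() {
  curl -sS --fail "https://api.anthropic.com/v1/dreams/$1" \
    -H 'anthropic-version: 2026-10-21' \
    -H 'anthropic-beta: dreaming-2026-04-21' \
    -H "Authorization: Bearer $ANTHROPIC_API_KEY"
}

# Hypothetical helper: poll until the dream reaches a final status, then print it.
wait_for_dream() {
  while :; do
    body=$(fetch_dream "$1") || return 1
    state=$(printf '%s' "$body" | dream_status)
    case "$state" in
      completed|failed|canceled)
        echo "$state"
        return 0
        ;;
      pending|running)
        # POLL_INTERVAL is a hypothetical setting, in seconds.
        sleep "${POLL_INTERVAL:-10}"
        ;;
      *)
        echo "unexpected status: $state" >&2
        return 1
        ;;
    esac
  done
}
```

Call it as `wait_for_dream "$DREAM_ID"`, where `DREAM_ID` holds the `id` from the create response. Stopping on an unrecognized status keeps the loop from running forever if the response shape changes.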

## Headers

- `"anthropic-version": optional string`

  The version of the Claude API you want to use.

  Read more in the [versioning guide and version history](https://platform.claude.com/docs/en/api/versioning?sdk=http).

- `"anthropic-beta": optional array of AnthropicBeta`

  This endpoint is in beta: requests must send `dreaming-2026-04-21` in this header.

  - `string`

  - `"computer-use-2024-10-22"`

  - `"computer-use-2025-01-24"`

  - `"output-128k-2025-02-19"`

  - `"mcp-client-2025-04-04"`

  - `"mcp-client-2025-11-20"`

  - `"dev-full-thinking-2025-05-14"`

  - `"interleaved-thinking-2025-05-14"`

  - `"code-execution-2025-05-22"`

  - `"context-1m-2025-08-07"`

  - `"context-management-2025-06-27"`

  - `"model-context-window-exceeded-2025-08-26"`

  - `"fast-mode-2026-02-01"`

  - `"output-300k-2026-03-24"`

  - `"user-profiles-2026-03-24"`

  - `"user-profiles-2026-08-18"`

  - `"user-profiles-2026-09-04"`

  - `"advisor-tool-2026-03-01"`

  - `"managed-agents-2026-04-01"`

  - `"dreaming-2026-04-21"`

  - `"thinking-token-count-2026-05-13"`

  - `"server-side-fallback-2026-06-01"`

  - `"server-side-fallback-2026-07-01"`

  - `"fallback-credit-2026-06-01"`

  - `"fallback-credit-2026-07-01"`

  - `"agent-memory-2026-07-22"`

  - `"mid-conversation-tool-changes-2026-07-01"`

  - `"compact-2026-01-12"`

  - `"computer-use-2025-11-24"`

  - `"mcp-tunnels-2026-06-22"`

  - `"structured-outputs-2025-11-13"`

  - `"task-budgets-2026-03-13"`

  - `"thinking-display-updates-2026-08-18"`

  - `"mid-conversation-output-config-2026-07-01"`

  - `"thinking-binding-controls-2026-08-01"`

  - `"mid-conversation-system-clear-at-2026-08-21"`

  - `"compact-2026-09-04"`

  - `"inline-tools-2026-09-15"`

  - `"mcp-client-2026-09-15"`

  - `"ce-plugins-2026-09-01"`

  - `"spend-limit-reads-2026-09-26"`

  - `"telemetry-destinations-2026-08-11"`

  - `"webhooks-2026-10-07"`

  - `"admin-user-sign-out-2026-10-08"`

  - `"message-threads-2026-08-12"`

  - `"analytics-usage-cost-2026-08-24"`

  - `"experimental-claude-tag-2026-10-21"`

  - `"admin-ip-allowlist-2026-10-22"`

  - `"ce-claude-code-managed-settings-2026-10-06"`

  - `"ce-connectors-2026-09-16"`

  - `"ce-project-tags-2026-10-09"`

  - `"efs-2026-10-01"`

  - `"google-managed-data-controls-2026-09-01"`

  - `"mcp-client-2026-11-21"`

  - `"platform-efs-attestation-2026-11-05"`

  - `"resumption-2026-10-08"`

  - `"thinking-display-titles-2026-12-01"`

  - `"user-profiles-billing-2026-10-01"`

- `"anthropic-workspace-id": optional string`

  Optional header to select the Workspace for this request. The value is a Workspace ID (for example, `wrkspc_011CZkZaBF1tNoB5wlCeusgy`).

  Only needed for credentials that can act on more than one Workspace. A credential that belongs to a specific Workspace may omit it; if sent, it must match that Workspace.
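
One way to apply these header rules is a small `curl` wrapper that always sends the beta header and sends the Workspace header only when a Workspace ID is set. This is a sketch: the `dreams_curl` name and the `ANTHROPIC_WORKSPACE_ID` variable are hypothetical, and the version and authorization values are copied from the request example on this page.

```bash
# Hypothetical wrapper: pass any extra curl arguments (URL, -d, ...) through.
dreams_curl() {
  # ANTHROPIC_WORKSPACE_ID is a hypothetical variable. Set it only when the
  # credential can act on more than one Workspace.
  if [ -n "${ANTHROPIC_WORKSPACE_ID:-}" ]; then
    set -- -H "anthropic-workspace-id: $ANTHROPIC_WORKSPACE_ID" "$@"
  fi

  # The dreaming beta header is required for this endpoint.
  curl -sS \
    -H 'Content-Type: application/json' \
    -H 'anthropic-version: 2026-10-21' \
    -H 'anthropic-beta: dreaming-2026-04-21' \
    -H "Authorization: Bearer $ANTHROPIC_API_KEY" \
    "$@"
}
```

Leaving the header out when the variable is empty avoids sending a value that doesn't match a Workspace-scoped credential.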

## Body parameters

- `inputs: array of BetaDreamInput`

  The memory store and sessions for the dream to read. The array must contain exactly one `memory_store` entry and exactly one `sessions` entry.

  - `BetaDreamMemoryStoreInput object`

    The memory store that a dream reads, given as an entry in `inputs`.

    With `output_behavior` set to `update_existing`, the dream writes its result into this memory store. Otherwise the dream doesn't change it.

    - `type: "memory_store"`

    - `memory_store_id: string`

      The ID of the memory store for the dream to read (`memstore_...`).

      The memory store must be in the same workspace as the dream and must not be archived.

      minLength: 1

  - `BetaDreamSessionsInput object`

    The sessions that a dream reads, given as an entry in `inputs`.

    - `type: "sessions"`

    - `session_ids: array of string`

      The IDs of the sessions whose transcripts the dream reads (`sesn_...`).

      Give 1 to 100 IDs, with no duplicates. Each session must be in the same workspace as the dream. Responses list the IDs in sorted order.

- `model: string or BetaDreamModelConfigParam`

  The model that runs a dream, given as a model ID or as an object with `id` and `speed`.

  In the object form, `speed` can only be `standard`.

  The [Availability section of the Dreams guide](https://platform.claude.com/docs/en/managed-agents/dreams?sdk=http#feature-availability) lists the supported models.

  - `string`

  - `BetaDreamModelConfigParam object`

    The object form of `model` in a request to create a dream.

    - `id: string`

      The ID of the model to run the dream with.

      The ID can be 1 to 256 characters long.

      The [Availability section of the Dreams guide](https://platform.claude.com/docs/en/managed-agents/dreams?sdk=http#feature-availability) lists the supported models.

      minLength: 1, maxLength: 256

    - `speed: optional "standard" or "fast" or null`

      How fast the model generates output for the dream. Defaults to `standard`.

      The type lists `fast`, but dreams accept only `standard`.

      - `"standard"`

      - `"fast"`

- `instructions: optional string or null`

  Guidance that steers how the dream reads the sessions and organizes the output memory store, from 1 to 4,096 characters.

  See the [Dreams guide](https://platform.claude.com/docs/en/managed-agents/dreams?sdk=http#steer-with-instructions) for what kinds of instructions work well.

  minLength: 1, maxLength: 4096

- `output_behavior: optional BetaOutputBehavior`

  Which memory store a dream writes its result to. Defaults to `create_new` when left out of a create request.

  - `BetaOutputBehaviorCreateNew object`

    Write the result to a new memory store that starts as a copy of the input memory store. This is the default.

    The new memory store is in the same workspace as the dream. The dream doesn't change the input memory store.

    - `type: "create_new"`

  - `BetaOutputBehaviorUpdateExisting object`

    Write the result into the input memory store instead of a new memory store.

    The credential must be allowed to write memory stores, or the request returns a 403 error. If another `update_existing` dream on the same memory store hasn't fully stopped, the request returns a 409 error.

    - `type: "update_existing"`

    - `memory_store_id: string`

      The ID of the memory store for the dream to write its result to (`memstore_...`). It must be the memory store in the `memory_store` entry of `inputs`.

      minLength: 1
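
The body rules above can be sketched as a function that checks the session IDs locally and then prints the request JSON. The `build_dream_body` name and its argument order are hypothetical. The sketch assumes that IDs contain no characters that need JSON escaping, and it leaves out the optional `instructions` field.

```bash
# Hypothetical helper.
# Usage: build_dream_body STORE_ID MODEL_ID MODE SESSION_ID...
# MODE is create_new or update_existing.
build_dream_body() {
  store=$1
  model=$2
  mode=$3
  shift 3

  # session_ids must hold 1 to 100 IDs.
  if [ "$#" -lt 1 ] || [ "$#" -gt 100 ]; then
    echo "give 1 to 100 session IDs" >&2
    return 1
  fi

  # session_ids must not contain duplicates.
  if [ -n "$(printf '%s\n' "$@" | sort | uniq -d)" ]; then
    echo "session IDs must be unique" >&2
    return 1
  fi

  case "$mode" in
    create_new)
      behavior='{"type":"create_new"}'
      ;;
    update_existing)
      # The target must be the same memory store as the one in inputs.
      behavior="{\"type\":\"update_existing\",\"memory_store_id\":\"$store\"}"
      ;;
    *)
      echo "unknown mode: $mode" >&2
      return 1
      ;;
  esac

  # ASSUMPTION: IDs need no JSON escaping. Join them as quoted strings.
  ids=$(printf '"%s",' "$@")
  ids=${ids%,}

  printf '{"inputs":[{"type":"memory_store","memory_store_id":"%s"},{"type":"sessions","session_ids":[%s]}],"model":"%s","output_behavior":%s}\n' \
    "$store" "$ids" "$model" "$behavior"
}
```

Reusing one `store` value for both `inputs` and `output_behavior` means an `update_existing` request can't name two different memory stores. Workspace and archive checks still happen on the server.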

## Returns

- `BetaDream object`

  An asynchronous job that reads a memory store and past sessions, then writes a reorganized version of that memory store.

  By default, the dream writes its result to a new memory store and doesn't change the input memory store. With `output_behavior` set to `update_existing`, it writes its result into the input memory store instead.

  The Dreams API is in research preview: the request and response shapes are volatile and may change without the deprecation period that applies to stable endpoints.

  See the [Dreams guide](https://platform.claude.com/docs/en/managed-agents/dreams?sdk=http#how-it-works) for what a dream reads and produces.

  - `type: "dream"`

  - `id: string`

    The unique ID of the dream (`drm_...`).

  - `archived_at: string or null`

    When the dream was archived, in RFC 3339 format, or `null` if it hasn't been archived.

    format: date-time

  - `created_at: string`

    When the dream was created, in RFC 3339 format.

    Lists of dreams are sorted by this time, newest first.

    format: date-time

  - `ended_at: string or null`

    When the dream reached `completed`, `failed`, or `canceled`, in RFC 3339 format, or `null` if it is still `pending` or `running`.

    format: date-time

  - `error: BetaDreamErrorObject or null`

    Why the dream failed, or `null` if `status` isn't `failed`.

    - `type: string`

      A code for why the dream failed, such as `timeout` or `internal_error`.

      The [Dreams guide](https://platform.claude.com/docs/en/managed-agents/dreams?sdk=http#errors) lists common error codes and when they occur.

    - `message: string`

      A human-readable explanation of why the dream failed.

  - `inputs: array of BetaDreamInput`

    The sources that the dream reads, from the request that created it.

    - `BetaDreamMemoryStoreInput object`

      The memory store that a dream reads, given as an entry in `inputs`.

      With `output_behavior` set to `update_existing`, the dream writes its result into this memory store. Otherwise the dream doesn't change it.

      - `type: "memory_store"`

      - `memory_store_id: string`

        The ID of the memory store for the dream to read (`memstore_...`).

        The memory store must be in the same workspace as the dream and must not be archived.

        minLength: 1

    - `BetaDreamSessionsInput object`

      The sessions that a dream reads, given as an entry in `inputs`.

      - `type: "sessions"`

      - `session_ids: array of string`

        The IDs of the sessions whose transcripts the dream reads (`sesn_...`).

        Give 1 to 100 IDs, with no duplicates. Each session must be in the same workspace as the dream. Responses list the IDs in sorted order.

  - `instructions: string or null`

    The guidance given when the dream was created, or `null` if none was given.

  - `model: BetaDreamModelConfig`

    The model that runs a dream, from the request that created it.

    The dream uses this model for all of its work. The response always gives the model as an object, even if the request gave only a model ID.

    - `id: string`

      The ID of the model that runs the dream, as given in the request that created it.

      minLength: 1, maxLength: 256

    - `speed: optional "standard" or "fast"`

      How fast the model generates output for the dream. Always `standard`.

      - `"standard"`

      - `"fast"`

  - `output_behavior: BetaOutputBehavior`

    Where the dream writes its result, as set in the request that created the dream. If that request left out `output_behavior`, the dream uses the `create_new` behavior.

    - `BetaOutputBehaviorCreateNew object`

      Write the result to a new memory store that starts as a copy of the input memory store. This is the default.

      The new memory store is in the same workspace as the dream. The dream doesn't change the input memory store.

      - `type: "create_new"`

    - `BetaOutputBehaviorUpdateExisting object`

      Write the result into the input memory store instead of a new memory store.

      The credential must be allowed to write memory stores, or the request returns a 403 error. If another `update_existing` dream on the same memory store hasn't fully stopped, the request returns a 409 error.

      - `type: "update_existing"`

      - `memory_store_id: string`

        The ID of the memory store for the dream to write its result to (`memstore_...`). It must be the memory store in the `memory_store` entry of `inputs`.

        minLength: 1

  - `outputs: array of BetaDreamOutput`

    A one-item array with the memory store that holds the dream's result, or an empty array until the dream records that memory store.

    The array is empty while the dream is `pending` and for a short time after it starts `running`. It can stay empty if the dream fails or is canceled before then. The memory store holds the complete result only once `status` is `completed`.

    See the [Dreams guide](https://platform.claude.com/docs/en/managed-agents/dreams?sdk=http#use-the-output) for how to review and use the result.

    - `type: "memory_store"`

    - `memory_store_id: string`

      The ID of the memory store that the dream writes its result to (`memstore_...`).

      With `output_behavior` set to `create_new`, this is a new memory store. With `update_existing`, it is the input memory store.

  - `session_id: string or null`

    The ID of the session that runs the dream (`sesn_...`), or `null` if that session hasn't started.

    Stream that session's events to follow what the dream reads and writes.

    See the [Dreams guide](https://platform.claude.com/docs/en/managed-agents/dreams?sdk=http#watch-the-pipeline-run) for how to watch a running dream.

  - `status: BetaDreamStatus`

    Where a dream is in its lifecycle.

    `completed`, `failed`, and `canceled` are final: once a dream has one of these statuses, its status doesn't change again.

    See the [Dreams guide](https://platform.claude.com/docs/en/managed-agents/dreams?sdk=http#lifecycle) for what each status means.

    - `"pending"`

      The dream is waiting to start and hasn't read its inputs yet.

      `outputs` is empty and every `usage` count is zero.

    - `"running"`

      The dream is reading its inputs and writing its result.

      `usage` updates while the dream has this status.

    - `"completed"`

      The dream finished and its output memory store holds the complete result.

    - `"failed"`

      The dream stopped with an error, which `error` describes.

      If `outputs` references a memory store, that memory store keeps what the dream wrote before it stopped.

    - `"canceled"`

      A cancel request stopped the dream before it reached `completed` or `failed`.

      If `outputs` references a memory store, that memory store keeps what the dream wrote. `usage` can keep changing after the cancel.

  - `usage: BetaDreamUsage`

    The dream's token counts, which stop changing once its `status` is `completed` or `failed`. After a cancel, they can keep changing.

    - `cache_creation_input_tokens: number`

      The dream's input tokens that were written to the prompt cache, for both the 5-minute and 1-hour cache durations.

      format: int32

    - `cache_read_input_tokens: number`

      The dream's input tokens that were read from the prompt cache.

      format: int32

    - `input_tokens: number`

      The dream's input tokens that weren't read from or written to the prompt cache.

      format: int32

    - `output_tokens: number`

      The tokens that the model generated for the dream.

      format: int32
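
Reading a dream object mostly comes down to combining `status` with `outputs`, and adding up the three input token counts. The sketch below does both with hypothetical helper names and messages. It uses plain text matching that assumes the field shapes listed above; a JSON parser is a safer choice in production.

```bash
# Hypothetical helper: describe the result of a dream JSON on stdin.
summarize_dream() {
  body=$(tr -d '\n')
  state=$(printf '%s' "$body" | grep -o '"status": *"[a-z]*"' | head -n 1 | cut -d '"' -f 4)
  # Match memory_store_id only inside the outputs array. Empty if outputs is [].
  store=$(printf '%s\n' "$body" |
    sed -n 's/.*"outputs": *\[[^]]*"memory_store_id": *"\([^"]*\)".*/\1/p')

  case "$state" in
    completed)
      echo "complete result in $store"
      ;;
    failed|canceled)
      # The store, if recorded, keeps what the dream wrote before it stopped.
      if [ -n "$store" ]; then
        echo "$state: possibly incomplete result in $store"
      else
        echo "$state: no output memory store"
      fi
      ;;
    *)
      echo "$state: result not ready"
      ;;
  esac
}

# Hypothetical helper: print one usage count by field name.
usage_count() {
  grep -o "\"$1\": *[0-9]*" | head -n 1 | tr -dc '0-9'
}

# Hypothetical helper: input_tokens excludes cache reads and writes,
# so the total input is the sum of the three counts.
total_input_tokens() {
  body=$(cat)
  uncached=$(printf '%s' "$body" | usage_count input_tokens)
  written=$(printf '%s' "$body" | usage_count cache_creation_input_tokens)
  cached=$(printf '%s' "$body" | usage_count cache_read_input_tokens)
  echo $((uncached + written + cached))
}
```

Checking `status` before using `outputs` matters because a `running` dream can already list its output memory store while the result is still incomplete.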

## Example

```bash
curl https://api.anthropic.com/v1/dreams \
    -H 'Content-Type: application/json' \
    -H 'anthropic-version: 2026-10-21' \
    -H 'anthropic-beta: dreaming-2026-04-21' \
    -H "Authorization: Bearer $ANTHROPIC_API_KEY" \
    -d '{
          "inputs": [
            {
              "memory_store_id": "x",
              "type": "memory_store"
            }
          ],
          "model": "string"
        }'
```

### Response (200)

```json
{
  "id": "id",
  "archived_at": "2019-12-27T18:11:19.117Z",
  "created_at": "2019-12-27T18:11:19.117Z",
  "ended_at": "2019-12-27T18:11:19.117Z",
  "error": {
    "message": "message",
    "type": "type"
  },
  "inputs": [
    {
      "memory_store_id": "x",
      "type": "memory_store"
    }
  ],
  "instructions": "instructions",
  "model": {
    "id": "x",
    "speed": "standard"
  },
  "output_behavior": {
    "type": "create_new"
  },
  "outputs": [
    {
      "memory_store_id": "memory_store_id",
      "type": "memory_store"
    }
  ],
  "session_id": "session_id",
  "status": "pending",
  "type": "dream",
  "usage": {
    "cache_creation_input_tokens": 0,
    "cache_read_input_tokens": 0,
    "input_tokens": 0,
    "output_tokens": 0
  }
}
```
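
A caller usually needs the dream ID from a 200 response and a way to tell apart the 403 and 409 errors documented for `update_existing`. This is a minimal sketch: the `create_dream` name, its exit codes, and its messages are hypothetical, and it assumes the causes listed on this page explain those two status codes.

```bash
# Hypothetical helper. Usage: create_dream REQUEST_JSON
# Prints the dream ID on success. The exit codes 1, 2, and 3 are arbitrary choices.
create_dream() {
  # -w appends the HTTP status code on its own line after the body.
  response=$(curl -sS -w '\n%{http_code}' https://api.anthropic.com/v1/dreams \
    -H 'Content-Type: application/json' \
    -H 'anthropic-version: 2026-10-21' \
    -H 'anthropic-beta: dreaming-2026-04-21' \
    -H "Authorization: Bearer $ANTHROPIC_API_KEY" \
    -d "$1") || return 1

  code=$(printf '%s\n' "$response" | tail -n 1)
  body=$(printf '%s\n' "$response" | sed '$d')

  case "$code" in
    200)
      # The drm_ prefix separates the dream ID from model.id.
      printf '%s\n' "$body" | grep -o '"id": *"drm_[^"]*"' | head -n 1 | cut -d '"' -f 4
      ;;
    403)
      # ASSUMPTION: the credential can't write memory stores.
      echo "403: check that the credential can write memory stores" >&2
      return 2
      ;;
    409)
      # ASSUMPTION: another update_existing dream on this store hasn't fully stopped.
      echo "409: wait for the other update_existing dream to stop, then retry" >&2
      return 3
      ;;
    *)
      echo "HTTP $code: $body" >&2
      return 1
      ;;
  esac
}
```

Separate exit codes let a script retry later on a 409 and stop on a 403, which a retry with the same credential is unlikely to fix.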

## Example (Claude Platform on AWS)

```bash
curl https://aws-external-anthropic.$AWS_REGION.api.aws/v1/dreams \
    -H 'Content-Type: application/json' \
    -H 'anthropic-version: 2026-10-21' \
    -H 'anthropic-beta: dreaming-2026-04-21' \
    --aws-sigv4 "aws:amz:$AWS_REGION:aws-external-anthropic" \
    --user "$AWS_ACCESS_KEY_ID:$AWS_SECRET_ACCESS_KEY" \
    -H "x-amz-security-token: $AWS_SESSION_TOKEN" \
    -H "anthropic-workspace-id: $ANTHROPIC_AWS_WORKSPACE_ID" \
    -d '{
          "inputs": [
            {
              "memory_store_id": "x",
              "type": "memory_store"
            }
          ],
          "model": "string"
        }'
```

## Example (Google Cloud, Anthropic managed)

```bash
curl https://claude.googleapis.com/v1/projects/$ANTHROPIC_GOOGLE_CLOUD_PROJECT/locations/global/workspaces/$ANTHROPIC_GOOGLE_CLOUD_WORKSPACE_ID/invoke/v1/dreams \
    -H 'Content-Type: application/json' \
    -H 'anthropic-version: 2026-10-21' \
    -H 'anthropic-beta: dreaming-2026-04-21' \
    -H "Authorization: Bearer $(gcloud auth application-default print-access-token)" \
    -d '{
          "inputs": [
            {
              "memory_store_id": "x",
              "type": "memory_store"
            }
          ],
          "model": "string"
        }'
```