---
title: Create a Memory (Amazon Bedrock)
url: https://platform.claude.com/docs/en/api/beta/bedrock/memory_stores/memories/create
---

# Create a Memory (Amazon Bedrock)

**POST** `/anthropic/v1/memory_stores/{memory_store_id}/memories`

Creates a memory, a text document stored at a path, in the specified memory store.

## Path parameters

- `memory_store_id: string`

  The ID of the memory store to create the memory in (`memstore_...`).

## Query parameters

- `view: optional BetaManagedAgentsMemoryView`

  Whether a `memory` or `memory_version` in the response includes its `content`. Defaults to `full` on retrieve operations and to `basic` on list, create, and update operations.

  With `full`, list operations return at most 20 items per page.

  - `"basic"`

    Return the object with `content` set to `null`. The `content_size_bytes` and `content_sha256` fields remain populated, so sync clients can diff without fetching content.

  - `"full"`

    Return the object with `content` populated. On list endpoints, `view=full` caps `limit` at 20.
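
Because create defaults to `basic`, you have to ask for `full` to get `content` back in the response. The following is a minimal sketch of building the request URL with an optional `view`. The host comes from the curl example on this page. The helper name `memories_url`, the region `us-east-1`, and the ID `memstore_example` are hypothetical.

```bash
# Print the create-memory URL, with an optional view query parameter.
# memories_url is a hypothetical helper, not part of the API.
# Usage: memories_url REGION STORE_ID [basic|full]
memories_url() {
  local url="https://bedrock.$1.amazonaws.com/anthropic/v1/memory_stores/$2/memories"
  case "${3:-}" in
    "") ;;                             # no view: create defaults to basic
    basic|full) url="$url?view=$3" ;;  # the two documented values
    *) echo "view must be basic or full" >&2; return 1 ;;
  esac
  printf '%s\n' "$url"
}

# The region and store ID are placeholder values.
memories_url us-east-1 memstore_example full
```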

## Headers

- `"anthropic-version": optional string`

  The version of the Claude API you want to use.

  See [API versioning](https://platform.claude.com/docs/en/api/versioning?sdk=http) for details and the version history.

- `"anthropic-beta": optional array of AnthropicBeta`

  This endpoint is in beta, so requests must send `managed-agents-2026-04-01` in this header even though the header is typed as optional.

  - `string`

  - `"computer-use-2024-10-22"`

  - `"computer-use-2025-01-24"`

  - `"output-128k-2025-02-19"`

  - `"mcp-client-2025-04-04"`

  - `"mcp-client-2025-11-20"`

  - `"dev-full-thinking-2025-05-14"`

  - `"interleaved-thinking-2025-05-14"`

  - `"code-execution-2025-05-22"`

  - `"context-1m-2025-08-07"`

  - `"context-management-2025-06-27"`

  - `"model-context-window-exceeded-2025-08-26"`

  - `"fast-mode-2026-02-01"`

  - `"output-300k-2026-03-24"`

  - `"user-profiles-2026-03-24"`

  - `"user-profiles-2026-08-18"`

  - `"user-profiles-2026-09-04"`

  - `"advisor-tool-2026-03-01"`

  - `"managed-agents-2026-04-01"`

  - `"dreaming-2026-04-21"`

  - `"thinking-token-count-2026-05-13"`

  - `"server-side-fallback-2026-06-01"`

  - `"server-side-fallback-2026-07-01"`

  - `"fallback-credit-2026-06-01"`

  - `"fallback-credit-2026-07-01"`

  - `"agent-memory-2026-07-22"`

  - `"mid-conversation-tool-changes-2026-07-01"`

  - `"compact-2026-01-12"`

  - `"computer-use-2025-11-24"`

  - `"mcp-tunnels-2026-06-22"`

  - `"structured-outputs-2025-11-13"`

  - `"task-budgets-2026-03-13"`

  - `"thinking-display-updates-2026-08-18"`

  - `"mid-conversation-output-config-2026-07-01"`

  - `"thinking-binding-controls-2026-08-01"`

  - `"mid-conversation-system-clear-at-2026-08-21"`

  - `"compact-2026-09-04"`

  - `"inline-tools-2026-09-15"`

  - `"mcp-client-2026-09-15"`

  - `"ce-plugins-2026-09-01"`

  - `"spend-limit-reads-2026-09-26"`

  - `"telemetry-destinations-2026-08-11"`

  - `"webhooks-2026-10-07"`

  - `"admin-user-sign-out-2026-10-08"`

  - `"message-threads-2026-08-12"`

  - `"analytics-usage-cost-2026-08-24"`

  - `"experimental-claude-tag-2026-10-21"`

  - `"admin-ip-allowlist-2026-10-22"`

  - `"ce-claude-code-managed-settings-2026-10-06"`

  - `"ce-connectors-2026-09-16"`

  - `"ce-project-tags-2026-10-09"`

  - `"efs-2026-10-01"`

  - `"google-managed-data-controls-2026-09-01"`

  - `"mcp-client-2026-11-21"`

  - `"platform-efs-attestation-2026-11-05"`

  - `"resumption-2026-10-08"`

  - `"thinking-display-titles-2026-12-01"`

  - `"user-profiles-billing-2026-10-01"`
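
The header takes an array of values, one of which must be `managed-agents-2026-04-01`. Here is a minimal sketch that always includes the required value. It assumes that multiple values are sent as one comma-separated header, which this page doesn't state. The helper name `beta_header` is hypothetical, and the extra beta in the usage line is only an arbitrary pick from the list.

```bash
# Print an anthropic-beta header that always contains the required beta.
# beta_header is a hypothetical helper.
# Assumption: multiple values are joined with commas in a single header.
# Usage: beta_header [EXTRA_BETA...]
beta_header() {
  local value="managed-agents-2026-04-01"
  local beta
  for beta in "$@"; do
    case ",$value," in
      *",$beta,"*) ;;              # already present, skip the duplicate
      *) value="$value,$beta" ;;
    esac
  done
  printf 'anthropic-beta: %s\n' "$value"
}

beta_header mcp-client-2025-11-20
# anthropic-beta: managed-agents-2026-04-01,mcp-client-2025-11-20
```

You can pass the result to curl as `-H "$(beta_header)"`.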

## Body parameters

- `content: string or null`

  The UTF-8 text content of the new memory. Pass `""` to create an empty memory.

  The maximum size is 100 kB (102,400 bytes).

- `path: string`

  The path of the new memory, such as `/projects/foo/notes.md`. Paths are case-sensitive.

  A path starts with `/` and has 1 to 20 segments. A segment can't be empty and can't be `.` or `..`. A path can't contain control characters, format characters, or the line and paragraph separators U+2028 and U+2029. It must be in Unicode Normalization Form C and at most 1,024 bytes long.

  minLength: 2, maxLength: 1024, pattern: `^(/[^/ ]+)+$`
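
Most of these constraints can be checked locally before you send a request. This is a partial sketch, not the server's validation: it covers byte length, segment rules, control characters, and spaces (taking the listed pattern literally), but not format characters, U+2028, U+2029, or Normalization Form C. The helper names `check_memory_path` and `check_memory_content` are hypothetical.

```bash
# Hypothetical helper: succeed if the path passes a subset of the documented rules.
# Not checked: format characters, U+2028, U+2029, Unicode Normalization Form C.
check_memory_path() {
  local mem_path="$1"
  local bytes rest segment count=0
  # wc -c counts bytes, which is the unit the 1,024 limit uses.
  bytes=$(( $(printf '%s' "$mem_path" | wc -c) ))
  [ "$bytes" -ge 2 ] && [ "$bytes" -le 1024 ] || return 1
  case "$mem_path" in
    *[[:cntrl:]]*|*" "*) return 1 ;;  # control characters; spaces per the pattern
    /*) ;;                            # must start with a slash
    *) return 1 ;;
  esac
  # Append a slash so every segment, including the last, ends with one.
  rest="${mem_path#/}/"
  while [ -n "$rest" ]; do
    segment="${rest%%/*}"
    rest="${rest#*/}"
    case "$segment" in
      ""|.|..) return 1 ;;            # empty, "." and ".." segments are invalid
    esac
    count=$((count + 1))
  done
  [ "$count" -le 20 ]
}

# Hypothetical helper: succeed if the file fits within 102,400 bytes.
check_memory_content() {
  [ "$(( $(wc -c < "$1") ))" -le 102400 ]
}

check_memory_path /projects/foo/notes.md && echo "path ok"  # prints "path ok"
```

A trailing slash, as in `/projects/foo/`, fails because it produces an empty last segment.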

## Returns

- `BetaManagedAgentsMemory object`

  A text document at a path inside a memory store.

  `content` is `null` when the response uses `view=basic`. `content_size_bytes` and `content_sha256` are always set, so you can detect changes without fetching the content. To retrieve, update, or delete a memory, pass its ID, which stays the same when its path changes.

  See the [memory guide](https://platform.claude.com/docs/en/managed-agents/memory?sdk=http#view-and-edit-memories) to learn more about working with memories.

  - `type: "memory"`

  - `id: string`

    The unique ID of the memory (`mem_...`). It stays the same when the memory's path changes.

    To retrieve, update, or delete the memory, pass this ID.

  - `content_sha256: string`

    The SHA-256 digest of the UTF-8 `content` bytes, as 64 lowercase hex characters. The server applies no normalization, so clients can compute the same hash locally, both to check for staleness and to use as the `content_sha256` precondition on update. It is set regardless of `view`.

  - `content_size_bytes: number`

    The size of the memory's `content` in UTF-8 bytes. It is set regardless of `view`.

    format: int32

  - `created_at: string`

    When the memory was created, in RFC 3339 format.

    format: date-time

  - `memory_store_id: string`

    The ID of the memory store that the memory belongs to (`memstore_...`).

  - `memory_version_id: string`

    The ID of the memory version that holds the memory's current content (`memver_...`).

    Memory versions don't have a flag that marks the latest one. To find it, look for the version whose ID matches this field.

    See the [memory guide](https://platform.claude.com/docs/en/managed-agents/memory?sdk=http#audit-memory-changes) to learn more about memory versions.

  - `path: string`

    The hierarchical path of the memory within the store, such as `/projects/foo/notes.md`. It always starts with `/` and is at most 1,024 bytes long. Paths are case-sensitive and unique within a store.

  - `updated_at: string`

    When the memory was last changed, in RFC 3339 format.

    To find out who made the change, look at `created_by` on the memory version that `memory_version_id` references.

    format: date-time

  - `content: optional string or null`

    The memory's UTF-8 text content, or `null` when the response uses `view=basic`.

    The maximum size is 100 kB (102,400 bytes).
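
Since `content_size_bytes` and `content_sha256` are always set, a client can compare them with a local copy without fetching `content`. Below is a minimal sketch of that check, assuming the local copy is a UTF-8 file and `sha256sum` is available (`shasum -a 256` is a common substitute). The helper name `is_in_sync` is hypothetical, and the size and hash in the usage lines stand in for values read from a response.

```bash
# Hypothetical helper: succeed if a local file matches a memory's size and hash.
# Assumption: sha256sum is installed.
# Usage: is_in_sync FILE CONTENT_SIZE_BYTES CONTENT_SHA256
is_in_sync() {
  local size hash
  # Compare sizes first, so a size mismatch skips the hash computation.
  size=$(( $(wc -c < "$1") ))
  [ "$size" -eq "$2" ] || return 1
  # Hash the raw bytes; sha256sum prints lowercase hex as its first field.
  hash=$(sha256sum < "$1" | cut -d ' ' -f 1)
  [ "$hash" = "$3" ]
}

# Placeholder data: a 3-byte file containing "abc" and its SHA-256 digest.
local_copy=$(mktemp)
printf 'abc' > "$local_copy"
is_in_sync "$local_copy" 3 \
  ba7816bf8f01cfea414140de5dae2223b00361a396177a9cb410ff61f20015ad \
  && echo "in sync"  # prints "in sync"
rm -f "$local_copy"
```

Because the server applies no normalization, any byte difference, including a trailing newline, changes the hash.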

## Example

```bash
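# Requires AWS_REGION, MEMORY_STORE_ID, and AWS credentials in the environment.
# The x-amz-security-token header applies to temporary credentials only.
curl "https://bedrock.$AWS_REGION.amazonaws.com/anthropic/v1/memory_stores/$MEMORY_STORE_ID/memories" \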
    -H 'Content-Type: application/json' \
    -H 'anthropic-version: 2026-10-21' \
    -H 'anthropic-beta: managed-agents-2026-04-01' \
    --aws-sigv4 "aws:amz:$AWS_REGION:bedrock" \
    --user "$AWS_ACCESS_KEY_ID:$AWS_SECRET_ACCESS_KEY" \
    -H "x-amz-security-token: $AWS_SESSION_TOKEN" \
    -d '{
          "content": "content",
          "path": "/P"
        }'
```

### Response (200)

```json
{
  "id": "id",
  "content_sha256": "content_sha256",
  "content_size_bytes": 0,
  "created_at": "2019-12-27T18:11:19.117Z",
  "memory_store_id": "memory_store_id",
  "memory_version_id": "memory_version_id",
  "path": "path",
  "type": "memory",
  "updated_at": "2019-12-27T18:11:19.117Z",
  "content": "content"
}
```
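
For scripts, the curl request can be wrapped so that it reads the JSON body from standard input and sends the session token only when one is set. This is a sketch that assumes curl 7.76 or later (for `--fail-with-body`) and, in the usage comment, jq 1.6 or later (for `--rawfile`). The helper name `create_memory` and the file `notes.md` are hypothetical.

```bash
# Hypothetical helper: create a memory from a JSON body read on standard input.
# Assumption: curl 7.76 or later.
# Usage: create_memory STORE_ID < body.json
create_memory() {
  # Reuse the positional parameters as the curl argument list.
  set -- "https://bedrock.$AWS_REGION.amazonaws.com/anthropic/v1/memory_stores/$1/memories" \
    -H 'Content-Type: application/json' \
    -H 'anthropic-version: 2026-10-21' \
    -H 'anthropic-beta: managed-agents-2026-04-01' \
    --aws-sigv4 "aws:amz:$AWS_REGION:bedrock" \
    --user "$AWS_ACCESS_KEY_ID:$AWS_SECRET_ACCESS_KEY"
  # Only temporary credentials come with a session token.
  if [ -n "${AWS_SESSION_TOKEN:-}" ]; then
    set -- "$@" -H "x-amz-security-token: $AWS_SESSION_TOKEN"
  fi
  # Exit with a nonzero status on HTTP errors, but still print the error body.
  curl -sS --fail-with-body "$@" --data-binary @-
}

# Example call (needs credentials; notes.md is a hypothetical local file):
# jq -n --arg path /projects/foo/notes.md --rawfile content notes.md \
#   '{path: $path, content: $content}' | create_memory "$MEMORY_STORE_ID"
```

Building the body with jq escapes quotes and newlines in the file, which hand-written JSON can easily get wrong.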