---
title: Create a Memory
url: https://platform.claude.com/docs/en/api/beta/memory_stores/memories/create
---

# Create a Memory

See the [Amazon Bedrock version](/docs/en/api/http/beta/bedrock/memory_stores/memories/create.md) of this page.

**POST** `/v1/memory_stores/{memory_store_id}/memories`

Creates a memory at the given path in a memory store.

## Path parameters

- `memory_store_id: string`

  The ID of the memory store to create the memory in (`memstore_...`).

## Query parameters

- `view: optional BetaManagedAgentsMemoryView`

  Whether a `memory` or `memory_version` in the response includes its `content`. Defaults to `full` on retrieve operations and to `basic` on list, create, and update operations.

  With `full`, list operations return at most 20 items per page.

  - `"basic"`

    Return the object with `content` set to `null`. The `content_size_bytes` and `content_sha256` fields remain populated, so sync clients can diff without fetching content.

  - `"full"`

    Return the object with `content` populated. On list endpoints, `view=full` caps `limit` at 20.
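
Because create defaults to `basic`, getting `content` back in the response takes an explicit `view=full`. The following is a minimal sketch of building the request URL, assuming the `api.anthropic.com` base URL from this page's first `curl` example. The helper name `create_memory_url` and the store ID `memstore_example` are hypothetical.

```bash
# Hypothetical helper (not part of any SDK): print the create URL for a store.
# Usage: create_memory_url STORE_ID [basic|full]
create_memory_url() {
  local url="https://api.anthropic.com/v1/memory_stores/$1/memories"
  case "${2:-}" in
    "")         printf '%s\n' "$url" ;;              # no view: create defaults to basic
    basic|full) printf '%s?view=%s\n' "$url" "$2" ;; # explicit view
    *)          echo "view must be basic or full" >&2; return 1 ;;
  esac
}

# memstore_example is a placeholder ID.
create_memory_url memstore_example full
# https://api.anthropic.com/v1/memory_stores/memstore_example/memories?view=full
```

Keep the URL in double quotes when passing it to `curl`, so the shell doesn't treat `?` as a glob character.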

## Headers

- `"anthropic-version": optional string`

  The version of the Claude API you want to use.

  See [versioning](https://platform.claude.com/docs/en/api/versioning?sdk=http) to learn more about API versions and the version history.

- `"anthropic-beta": optional array of AnthropicBeta`

  This endpoint is in beta, so although the header is typed as optional, requests must send `agent-memory-2026-07-22` or `managed-agents-2026-04-01` in it.

  - `string`

  - `"computer-use-2024-10-22"`

  - `"computer-use-2025-01-24"`

  - `"output-128k-2025-02-19"`

  - `"mcp-client-2025-04-04"`

  - `"mcp-client-2025-11-20"`

  - `"dev-full-thinking-2025-05-14"`

  - `"interleaved-thinking-2025-05-14"`

  - `"code-execution-2025-05-22"`

  - `"context-1m-2025-08-07"`

  - `"context-management-2025-06-27"`

  - `"model-context-window-exceeded-2025-08-26"`

  - `"fast-mode-2026-02-01"`

  - `"output-300k-2026-03-24"`

  - `"user-profiles-2026-03-24"`

  - `"user-profiles-2026-08-18"`

  - `"user-profiles-2026-09-04"`

  - `"advisor-tool-2026-03-01"`

  - `"managed-agents-2026-04-01"`

  - `"dreaming-2026-04-21"`

  - `"thinking-token-count-2026-05-13"`

  - `"server-side-fallback-2026-06-01"`

  - `"server-side-fallback-2026-07-01"`

  - `"fallback-credit-2026-06-01"`

  - `"fallback-credit-2026-07-01"`

  - `"agent-memory-2026-07-22"`

  - `"mid-conversation-tool-changes-2026-07-01"`

  - `"compact-2026-01-12"`

  - `"computer-use-2025-11-24"`

  - `"mcp-tunnels-2026-06-22"`

  - `"structured-outputs-2025-11-13"`

  - `"task-budgets-2026-03-13"`

  - `"thinking-display-updates-2026-08-18"`

  - `"mid-conversation-output-config-2026-07-01"`

  - `"thinking-binding-controls-2026-08-01"`

  - `"mid-conversation-system-clear-at-2026-08-21"`

  - `"compact-2026-09-04"`

  - `"inline-tools-2026-09-15"`

  - `"mcp-client-2026-09-15"`

  - `"ce-plugins-2026-09-01"`

  - `"spend-limit-reads-2026-09-26"`

  - `"telemetry-destinations-2026-08-11"`

  - `"webhooks-2026-10-07"`

  - `"admin-user-sign-out-2026-10-08"`

  - `"message-threads-2026-08-12"`

  - `"analytics-usage-cost-2026-08-24"`

  - `"experimental-claude-tag-2026-10-21"`

  - `"admin-ip-allowlist-2026-10-22"`

  - `"ce-claude-code-managed-settings-2026-10-06"`

  - `"ce-connectors-2026-09-16"`

  - `"ce-project-tags-2026-10-09"`

  - `"efs-2026-10-01"`

  - `"google-managed-data-controls-2026-09-01"`

  - `"mcp-client-2026-11-21"`

  - `"platform-efs-attestation-2026-11-05"`

  - `"resumption-2026-10-08"`

  - `"thinking-display-titles-2026-12-01"`

  - `"user-profiles-billing-2026-10-01"`

- `"anthropic-workspace-id": optional string`

  Optional header to select the Workspace for this request. The value is a Workspace ID (for example, `wrkspc_011CZkZaBF1tNoB5wlCeusgy`).

  Only needed for credentials that can act on more than one Workspace. A credential that belongs to a specific Workspace may omit it; if sent, it must match that Workspace.
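
These header rules can be sketched as a small function that always sends the beta header and adds the Workspace header only when an ID is given. The helper name `memory_headers` is hypothetical, the version and beta values are copied from this page's `curl` examples, and authentication is left out because it differs by platform.

```bash
# Hypothetical helper: print non-auth request headers, one per line.
# Usage: memory_headers [WORKSPACE_ID]
memory_headers() {
  # The beta header is required while the endpoint is in beta.
  printf '%s\n' \
    'Content-Type: application/json' \
    'anthropic-version: 2026-10-21' \
    'anthropic-beta: agent-memory-2026-07-22'
  # Add the Workspace header only when an ID was passed.
  if [ -n "${1:-}" ]; then
    printf 'anthropic-workspace-id: %s\n' "$1"
  fi
}

memory_headers wrkspc_011CZkZaBF1tNoB5wlCeusgy
```

With curl 7.55.0 or later, you can save the output to a file and pass it as `-H @headers.txt` (the file name is arbitrary).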

## Body parameters

- `content: string or null`

  The UTF-8 text content of the new memory. Pass `""` to create an empty memory.

  The maximum size is 100 kB (102,400 bytes).

- `path: string`

  The path of the new memory, such as `/projects/foo/notes.md`. Paths are case-sensitive.

  A path starts with `/` and has 1 to 20 segments. A segment can't be empty and can't be `.` or `..`. A path can't contain control characters, format characters, or the line and paragraph separators U+2028 and U+2029. It must be in Unicode Normalization Form C and at most 1,024 bytes long.

  minLength: 2, maxLength: 1024, pattern: `^(/[^/ ]+)+$`
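
A client can catch many invalid bodies before sending them. The following is a partial sketch of such a pre-check; `valid_memory_path` and `content_fits` are hypothetical names. It covers byte lengths, the leading `/`, the segment rules, and ASCII control characters. It doesn't apply the `pattern` or check non-ASCII control characters, format characters, U+2028, U+2029, or Normalization Form C, so a path that passes here may still be rejected by the server.

```bash
# Hypothetical helper: succeed if the path passes a subset of the path rules.
valid_memory_path() {
  local p="$1" bytes segments controls
  # wc -c counts bytes, which is the unit of the 1,024 limit.
  bytes=$(printf '%s' "$p" | wc -c)
  [ "$bytes" -ge 2 ] && [ "$bytes" -le 1024 ] || return 1
  # The path must start with a slash.
  case "$p" in /*) ;; *) return 1 ;; esac
  # Appending a slash lets these patterns also catch a bad last segment.
  case "$p/" in *//*|*/./*|*/../*) return 1 ;; esac
  # With no empty segments, the slash count equals the segment count.
  segments=$(printf '%s' "$p" | LC_ALL=C tr -cd '/' | wc -c)
  [ "$segments" -le 20 ] || return 1
  # In the C locale, [:cntrl:] matches ASCII control characters only.
  controls=$(printf '%s' "$p" | LC_ALL=C tr -cd '[:cntrl:]' | wc -c)
  [ "$controls" -eq 0 ]
}

# Hypothetical helper: succeed if the content is at most 102,400 bytes.
content_fits() {
  [ "$(printf '%s' "$1" | wc -c)" -le 102400 ]
}

for candidate in /projects/foo/notes.md /projects/../notes.md notes.md; do
  if valid_memory_path "$candidate"; then
    echo "ok: $candidate"
  else
    echo "rejected: $candidate"
  fi
done
# ok: /projects/foo/notes.md
# rejected: /projects/../notes.md
# rejected: notes.md
```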

## Returns

- `BetaManagedAgentsMemory object`

  A text document at a path inside a memory store.

  `content` is `null` when the response uses `view=basic`. `content_size_bytes` and `content_sha256` are always set, so you can detect changes without fetching the content. To retrieve, update, or delete a memory, pass its ID, which stays the same when its path changes.

  See the [memory guide](https://platform.claude.com/docs/en/managed-agents/memory?sdk=http#view-and-edit-memories) to learn more about working with memories.

  - `type: "memory"`

  - `id: string`

    The unique ID of the memory (`mem_...`). It stays the same when the memory's path changes.

    To retrieve, update, or delete the memory, pass this ID.

  - `content_sha256: string`

    The lowercase hex SHA-256 digest (64 characters) of the UTF-8 `content` bytes. The server applies no normalization, so clients can compute the same hash locally, both to check for stale copies and to use as the `content_sha256` precondition on update. It is set regardless of `view`.

  - `content_size_bytes: number`

    The size of the memory's `content` in UTF-8 bytes. It is set regardless of `view`.

    format: int32

  - `created_at: string`

    When the memory was created, in RFC 3339 format.

    format: date-time

  - `memory_store_id: string`

    The ID of the memory store that the memory belongs to (`memstore_...`).

  - `memory_version_id: string`

    The ID of the memory version that holds the memory's current content (`memver_...`).

    Memory versions don't have a flag that marks the latest one. Compare their IDs with this field instead.

    See the [memory guide](https://platform.claude.com/docs/en/managed-agents/memory?sdk=http#audit-memory-changes) to learn more about memory versions.

  - `path: string`

    The hierarchical path of the memory within the store, such as `/projects/foo/notes.md`. It always starts with `/` and is at most 1,024 bytes long. Paths are case-sensitive and unique within a store.

  - `updated_at: string`

    When the memory was last changed, in RFC 3339 format.

    To find out who made the change, look at `created_by` on the memory version that `memory_version_id` references.

    format: date-time

  - `content: optional string or null`

    The memory's UTF-8 text content, or `null` when the response uses `view=basic`.

    The maximum size is 100 kB (102,400 bytes).
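
Since `content_sha256` and `content_size_bytes` are always set, a local copy can be checked against a `basic` response. The following is a minimal sketch, assuming `sha256sum` from GNU coreutils is installed. The helper names are hypothetical, and `remote_sha256` stands in for a value read from a response.

```bash
# Hypothetical helper: lowercase hex SHA-256 of the exact bytes passed in.
# printf '%s' adds no trailing newline, which would change the digest.
local_sha256() {
  printf '%s' "$1" | sha256sum | cut -d ' ' -f 1
}

# Hypothetical helper: size in bytes (not characters).
local_size_bytes() {
  printf '%s' "$1" | wc -c | tr -d ' '
}

# Hypothetical helper: succeed if the local text differs from the remote digest.
# Usage: is_stale LOCAL_TEXT REMOTE_SHA256
is_stale() {
  [ "$(local_sha256 "$1")" != "$2" ]
}

# Stand-in for a response value: the SHA-256 digest of "abc".
remote_sha256=ba7816bf8f01cfea414140de5dae2223b00361a396177a9cb410ff61f20015ad

if is_stale abc "$remote_sha256"; then echo stale; else echo current; fi
# current
local_size_bytes 'café'
# 5
```

For content stored in a file, hash the file directly with `sha256sum`, because shell command substitution strips trailing newlines.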

## Example

```bash
curl "https://api.anthropic.com/v1/memory_stores/$MEMORY_STORE_ID/memories" \
    -H 'Content-Type: application/json' \
    -H 'anthropic-version: 2026-10-21' \
    -H 'anthropic-beta: agent-memory-2026-07-22' \
    -H "Authorization: Bearer $ANTHROPIC_API_KEY" \
    -d '{
          "content": "content",
          "path": "/P"
        }'
```

### Response (200)

```json
{
  "id": "id",
  "content_sha256": "content_sha256",
  "content_size_bytes": 0,
  "created_at": "2019-12-27T18:11:19.117Z",
  "memory_store_id": "memory_store_id",
  "memory_version_id": "memory_version_id",
  "path": "path",
  "type": "memory",
  "updated_at": "2019-12-27T18:11:19.117Z",
  "content": "content"
}
```
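
Real content often contains quotes and newlines, which must be escaped in the JSON body. One way to handle this is sketched here, assuming jq 1.6 or later (for `--rawfile`). The helper names are hypothetical; the URL, headers, and environment variables match the `curl` request above.

```bash
# Hypothetical helper: print a JSON body built from a local file.
# Usage: build_memory_body FILE MEMORY_PATH
build_memory_body() {
  # --rawfile reads the file as one string; jq escapes it on output.
  jq -cn --rawfile content "$1" --arg path "$2" \
    '{content: $content, path: $path}'
}

# Hypothetical helper: send that body to the create endpoint.
# Usage: create_memory_from_file FILE MEMORY_PATH
create_memory_from_file() {
  build_memory_body "$1" "$2" |
    curl "https://api.anthropic.com/v1/memory_stores/$MEMORY_STORE_ID/memories" \
        -H 'Content-Type: application/json' \
        -H 'anthropic-version: 2026-10-21' \
        -H 'anthropic-beta: agent-memory-2026-07-22' \
        -H "Authorization: Bearer $ANTHROPIC_API_KEY" \
        --data-binary @-
}
```

For example, `create_memory_from_file notes.md /projects/foo/notes.md` would upload a local `notes.md` (a placeholder file name) to that path.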

## Example (Claude Platform on AWS)

```bash
curl "https://aws-external-anthropic.$AWS_REGION.api.aws/v1/memory_stores/$MEMORY_STORE_ID/memories" \
    -H 'Content-Type: application/json' \
    -H 'anthropic-version: 2026-10-21' \
    -H 'anthropic-beta: agent-memory-2026-07-22' \
    --aws-sigv4 "aws:amz:$AWS_REGION:aws-external-anthropic" \
    --user "$AWS_ACCESS_KEY_ID:$AWS_SECRET_ACCESS_KEY" \
    -H "x-amz-security-token: $AWS_SESSION_TOKEN" \
    -H "anthropic-workspace-id: $ANTHROPIC_AWS_WORKSPACE_ID" \
    -d '{
          "content": "content",
          "path": "/P"
        }'
```

## Example (Google Cloud, Anthropic managed)

```bash
curl "https://claude.googleapis.com/v1/projects/$ANTHROPIC_GOOGLE_CLOUD_PROJECT/locations/global/workspaces/$ANTHROPIC_GOOGLE_CLOUD_WORKSPACE_ID/invoke/v1/memory_stores/$MEMORY_STORE_ID/memories" \
    -H 'Content-Type: application/json' \
    -H 'anthropic-version: 2026-10-21' \
    -H 'anthropic-beta: agent-memory-2026-07-22' \
    -H "Authorization: Bearer $(gcloud auth application-default print-access-token)" \
    -d '{
          "content": "content",
          "path": "/P"
        }'
```