---
title: Create a Memory Store (Amazon Bedrock)
url: https://platform.claude.com/docs/en/api/beta/bedrock/memory_stores/create
---

# Create a Memory Store (Amazon Bedrock)

**POST** `/anthropic/v1/memory_stores`

Creates a memory store on Amazon Bedrock: a named container for agent memories that you can attach to a session.

## Headers

- `"anthropic-version": optional string`

  The version of the Claude API you want to use.

  For details and the version history, see the [versioning documentation](https://platform.claude.com/docs/en/api/versioning?sdk=http).

- `"anthropic-beta": optional array of AnthropicBeta`

  This endpoint is in beta. Although the header is typed as optional, requests to this endpoint must include `managed-agents-2026-04-01` in it.

  - `string`

  - `"computer-use-2024-10-22"`

  - `"computer-use-2025-01-24"`

  - `"output-128k-2025-02-19"`

  - `"mcp-client-2025-04-04"`

  - `"mcp-client-2025-11-20"`

  - `"dev-full-thinking-2025-05-14"`

  - `"interleaved-thinking-2025-05-14"`

  - `"code-execution-2025-05-22"`

  - `"context-1m-2025-08-07"`

  - `"context-management-2025-06-27"`

  - `"model-context-window-exceeded-2025-08-26"`

  - `"fast-mode-2026-02-01"`

  - `"output-300k-2026-03-24"`

  - `"user-profiles-2026-03-24"`

  - `"user-profiles-2026-08-18"`

  - `"user-profiles-2026-09-04"`

  - `"advisor-tool-2026-03-01"`

  - `"managed-agents-2026-04-01"`

  - `"dreaming-2026-04-21"`

  - `"thinking-token-count-2026-05-13"`

  - `"server-side-fallback-2026-06-01"`

  - `"server-side-fallback-2026-07-01"`

  - `"fallback-credit-2026-06-01"`

  - `"fallback-credit-2026-07-01"`

  - `"agent-memory-2026-07-22"`

  - `"mid-conversation-tool-changes-2026-07-01"`

  - `"compact-2026-01-12"`

  - `"computer-use-2025-11-24"`

  - `"mcp-tunnels-2026-06-22"`

  - `"structured-outputs-2025-11-13"`

  - `"task-budgets-2026-03-13"`

  - `"thinking-display-updates-2026-08-18"`

  - `"mid-conversation-output-config-2026-07-01"`

  - `"thinking-binding-controls-2026-08-01"`

  - `"mid-conversation-system-clear-at-2026-08-21"`

  - `"compact-2026-09-04"`

  - `"inline-tools-2026-09-15"`

  - `"mcp-client-2026-09-15"`

  - `"ce-plugins-2026-09-01"`

  - `"spend-limit-reads-2026-09-26"`

  - `"telemetry-destinations-2026-08-11"`

  - `"webhooks-2026-10-07"`

  - `"admin-user-sign-out-2026-10-08"`

  - `"message-threads-2026-08-12"`

  - `"analytics-usage-cost-2026-08-24"`

  - `"experimental-claude-tag-2026-10-21"`

  - `"admin-ip-allowlist-2026-10-22"`

  - `"ce-claude-code-managed-settings-2026-10-06"`

  - `"ce-connectors-2026-09-16"`

  - `"ce-project-tags-2026-10-09"`

  - `"efs-2026-10-01"`

  - `"google-managed-data-controls-2026-09-01"`

  - `"mcp-client-2026-11-21"`

  - `"platform-efs-attestation-2026-11-05"`

  - `"resumption-2026-10-08"`

  - `"thinking-display-titles-2026-12-01"`

  - `"user-profiles-billing-2026-10-01"`
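
Because the header is an array with one required member, a script that opts in to other betas still has to send `managed-agents-2026-04-01`. The following is a minimal sketch of one way to build the header line. The `beta_header` helper is hypothetical. It joins several values with commas, as the Beta headers page describes.

```bash
# beta_header is a hypothetical helper, not part of any SDK or CLI.
# Several beta names share one header value, separated by commas.
beta_header() {
  local required="managed-agents-2026-04-01"
  local value="$required"
  local beta
  for beta in "$@"; do
    # Append each extra beta, skipping a repeat of the required one.
    if [ "$beta" != "$required" ]; then
      value="$value,$beta"
    fi
  done
  printf 'anthropic-beta: %s\n' "$value"
}

beta_header
# prints: anthropic-beta: managed-agents-2026-04-01

beta_header context-management-2025-06-27
# prints: anthropic-beta: managed-agents-2026-04-01,context-management-2025-06-27
```

Pass the result to curl with `-H "$(beta_header)"`. The second call only illustrates the joining. On Amazon Bedrock, memory store requests use `managed-agents-2026-04-01`.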

## Body parameters

- `name: string`

  The name of the memory store, 1 to 255 characters long, without control characters. Names don't have to be unique. Shown to the agent in sessions that attach the store.

  minLength: 1, maxLength: 255

- `backend: optional BetaManagedAgentsMemoryStoreBackend or null`

  Where the store's memories are kept. Omitting it or passing null is equivalent to `{"type": "managed"}`. Can't be changed after the store is created.

  - `BetaManagedAgentsManagedMemoryStoreBackend object`

    The service manages the memories. You supply no S3 bucket, and nothing is mounted in the sandbox.

    - `type: "managed"`

- `description: optional string`

  Free-text description of what the store contains, up to 1,024 characters. Shown to the agent in sessions that attach the store, so word it to be useful to the agent.

  maxLength: 1024

- `metadata: optional map[string]`

  Key-value pairs for your own use. At most 16 pairs, keys up to 64 characters, values up to 512 characters.
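
The limits on `name`, `description`, and `metadata` can be checked before sending a request. This is a sketch under stated assumptions: the `check_store_fields` and `check_metadata` helpers, their error messages, and the `key=value` argument format are hypothetical. It also assumes a UTF-8 locale, so that `${#var}` counts characters; the service may count length or classify control characters differently.

```bash
# Hypothetical helper: checks name (1 to 255 characters, no control characters)
# and the optional description (up to 1,024 characters).
# Assumption: a UTF-8 locale, so ${#var} counts characters rather than bytes.
check_store_fields() {
  local name="$1"
  local description="${2:-}"
  if [ "${#name}" -lt 1 ] || [ "${#name}" -gt 255 ]; then
    echo "name must be 1 to 255 characters long" >&2
    return 1
  fi
  case "$name" in
    *[[:cntrl:]]*)
      echo "name must not contain control characters" >&2
      return 1
      ;;
  esac
  if [ "${#description}" -gt 1024 ]; then
    echo "description must be at most 1024 characters long" >&2
    return 1
  fi
}

# Hypothetical helper: takes metadata as key=value arguments (an assumed format)
# and checks the pair count, key length, and value length.
check_metadata() {
  local pair key value
  if [ "$#" -gt 16 ]; then
    echo "metadata must have at most 16 pairs" >&2
    return 1
  fi
  for pair in "$@"; do
    key="${pair%%=*}"  # text before the first =
    value="${pair#*=}" # text after the first =
    if [ "${#key}" -gt 64 ] || [ "${#value}" -gt 512 ]; then
      echo "metadata pair too long: $key" >&2
      return 1
    fi
  done
}

# The metadata keys and values here are made up for illustration.
check_store_fields "User Preferences" "Per-user preferences and project context." &&
  check_metadata team=support env=staging &&
  echo "fields ok"
# prints: fields ok
```

Treat these checks as an early warning only; the API's own validation decides whether a request is accepted.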

## Returns

- `BetaManagedAgentsBedrockMemoryStore object`

  A `memory_store` on Amazon Bedrock: a named container for agent memories. Attach a store to a session via `resources[]`.

  - `type: "memory_store"`

  - `id: string`

    The unique ID of the memory store (`memstore_...`). Use it to attach the store to a session.

    pattern: `^memstore_(local_)?[0-9A-Za-z]{24}$`

  - `archived_at: string or null`

    When the memory store was archived. Null if it hasn't been archived.

    format: date-time

  - `backend: BetaManagedAgentsMemoryStoreBackend`

    Where the store's memories are kept. It never changes.

    - `BetaManagedAgentsManagedMemoryStoreBackend object`

      The service manages the memories. You supply no S3 bucket, and nothing is mounted in the sandbox.

      - `type: "managed"`

  - `created_at: string`

    When the memory store was created.

    format: date-time

  - `created_by: BetaManagedAgentsCallerIdentity or null`

    The caller that created the memory store. Null when no creator was recorded.

    - `BetaManagedAgentsPersonActor object`

      A person who signed in through an identity provider.

      - `type: "person_actor"`

      - `issuer: string`

        The person's identity provider.

        maxLength: 512

      - `subject: string`

        The person's subject identifier at that identity provider.

        maxLength: 1024

    - `BetaManagedAgentsRoleActor object`

      An IAM role.

      - `type: "role_actor"`

      - `arn: string`

        The IAM role's ARN.

        maxLength: 768

      - `role_id: string`

        The IAM role's unique ID.

        maxLength: 128

    - `BetaManagedAgentsIAMUserActor object`

      An IAM user.

      - `type: "iam_user_actor"`

      - `arn: string`

        The IAM user's ARN at the time of the request. Renaming the user changes its ARN but not its ID.

        maxLength: 768

      - `iam_user_id: string`

        The IAM user's unique ID.

        maxLength: 128

    - `BetaManagedAgentsRootUserActor object`

      The root user of an AWS account.

      - `type: "root_user_actor"`

      - `arn: string`

        The root user's ARN.

        maxLength: 768

  - `description: string`

    Free-text description of what the store contains. Empty string when unset.

  - `metadata: map[string]`

    Key-value pairs for your own use.

  - `name: string`

    Human-readable name for the store.

  - `resource_arn: string or null`

    ARN of the memory store itself, not of an IAM role. It never changes. Null for a store that was created without one.

    maxLength: 512

  - `updated_at: string`

    When the memory store was last changed. Archiving the store also updates this value, but only the first time the store is archived.

    format: date-time
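
`created_by` is a union whose `type` field determines which other fields are present. If you want to recognize the same creator across stores, one approach is to branch on `type` and compare the fields least likely to change. In this sketch, the `creator_key_fields` helper is hypothetical, and the choice of fields for each type is an assumption rather than guidance from the API.

```bash
# Hypothetical helper: given created_by.type, prints the fields to compare.
# Assumption: unique IDs are better keys than ARNs where both are available.
creator_key_fields() {
  case "$1" in
    person_actor)
      # Assumption: a subject is only meaningful together with its issuer.
      echo "issuer subject"
      ;;
    role_actor)
      echo "role_id"
      ;;
    iam_user_actor)
      # Renaming an IAM user changes its ARN but not its ID.
      echo "iam_user_id"
      ;;
    root_user_actor)
      # The ARN is the only identifying field on this variant.
      echo "arn"
      ;;
    *)
      echo "unrecognized actor type: $1" >&2
      return 1
      ;;
  esac
}

creator_key_fields role_actor
# prints: role_id
```

Handle a null `created_by` before branching, since it means no creator was recorded.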

## Example

```bash
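# Signs the request with AWS Signature Version 4. Reads AWS_REGION, AWS_ACCESS_KEY_ID,
# AWS_SECRET_ACCESS_KEY, and AWS_SESSION_TOKEN from the environment.
curl "https://bedrock.$AWS_REGION.amazonaws.com/anthropic/v1/memory_stores" \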
    -H 'Content-Type: application/json' \
    -H 'anthropic-version: 2026-10-21' \
    -H 'anthropic-beta: managed-agents-2026-04-01' \
    --aws-sigv4 "aws:amz:$AWS_REGION:bedrock" \
    --user "$AWS_ACCESS_KEY_ID:$AWS_SECRET_ACCESS_KEY" \
    -H "x-amz-security-token: $AWS_SESSION_TOKEN" \
    -d '{
          "name": "User Preferences",
          "description": "Per-user preferences and project context."
        }'
```
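
The request above sets two of the four body parameters and always passes a session token. As a sketch, the same call can be wrapped so that it accepts any body and sends `x-amz-security-token` only when a token is set, since long-term IAM access keys don't come with one. The `create_memory_store` wrapper and the metadata keys and values are hypothetical, and `--fail-with-body` assumes curl 7.76.0 or later.

```bash
# Hypothetical wrapper around the curl request. Takes the JSON body as $1.
create_memory_store() {
  local body="$1"
  # Reuse the positional parameters as the list of curl arguments.
  set -- \
    -H 'Content-Type: application/json' \
    -H 'anthropic-version: 2026-10-21' \
    -H 'anthropic-beta: managed-agents-2026-04-01' \
    --aws-sigv4 "aws:amz:$AWS_REGION:bedrock" \
    --user "$AWS_ACCESS_KEY_ID:$AWS_SECRET_ACCESS_KEY"
  # Add the token header only for temporary credentials.
  if [ -n "${AWS_SESSION_TOKEN:-}" ]; then
    set -- "$@" -H "x-amz-security-token: $AWS_SESSION_TOKEN"
  fi
  # Assumption: curl 7.76.0 or later. --fail-with-body exits nonzero on an
  # HTTP error status while still printing the response body.
  curl --silent --show-error --fail-with-body "$@" -d "$body" \
    "https://bedrock.$AWS_REGION.amazonaws.com/anthropic/v1/memory_stores"
}

# All four body parameters. The metadata keys and values are hypothetical.
store_body='{
  "name": "User Preferences",
  "description": "Per-user preferences and project context.",
  "backend": {"type": "managed"},
  "metadata": {"team": "support", "env": "staging"}
}'
```

With the AWS variables exported, run `create_memory_store "$store_body"`. Setting `backend` to `{"type": "managed"}` is equivalent to omitting it. Names don't have to be unique, so running the call twice may leave you with two stores that share a name.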

### Response (200)

```json
{
  "id": "memstore_01Wf3kQ8tZxB2mVr7HcJ4aNd",
  "archived_at": null,
  "backend": {
    "type": "managed"
  },
  "created_at": "2026-03-15T10:00:00Z",
  "created_by": {
    "arn": "arn:aws:iam::111122223333:role/ExampleRole",
    "role_id": "AROAEXAMPLEID",
    "type": "role_actor"
  },
  "description": "Per-user preferences and project context.",
  "metadata": {},
  "name": "User Preferences",
  "resource_arn": null,
  "type": "memory_store",
  "updated_at": "2026-03-15T10:00:00Z"
}
```
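
The `id` is the value you need to attach the store to a session. This minimal sketch reads it from a shortened copy of the response and checks it against the documented pattern. The `is_memory_store_id` helper is hypothetical, and the `sed` extraction assumes `id` appears as a key exactly once in the response.

```bash
# Shortened copy of the sample response.
response='{
  "id": "memstore_01Wf3kQ8tZxB2mVr7HcJ4aNd",
  "name": "User Preferences",
  "type": "memory_store"
}'

# Hypothetical helper: succeeds if $1 matches the documented ID pattern.
is_memory_store_id() {
  printf '%s\n' "$1" | grep -Eq '^memstore_(local_)?[0-9A-Za-z]{24}$'
}

# Assumption: "id" appears as a key exactly once (no metadata key named id).
store_id=$(printf '%s\n' "$response" | sed -n 's/.*"id": *"\([^"]*\)".*/\1/p')

if is_memory_store_id "$store_id"; then
  echo "$store_id"
fi
# prints: memstore_01Wf3kQ8tZxB2mVr7HcJ4aNd
```

If `jq` is available, `jq -r '.id'` parses the JSON properly and avoids that assumption. This page doesn't describe the shape of a session's `resources[]` entries, so the sketch stops at the ID.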