---
title: Create a Memory Store
url: https://platform.claude.com/docs/en/api/beta/memory_stores/create
---

# Create a Memory Store

See the [Amazon Bedrock version](/docs/en/api/http/beta/bedrock/memory_stores/create.md) of this page.

**POST** `/v1/memory_stores`

Creates a memory store: a named, workspace-scoped container for agent memories.

## Headers

- `"anthropic-version": optional string`

  The version of the Claude API you want to use.

  See the [versioning page](https://platform.claude.com/docs/en/api/versioning?sdk=http) for details on versioning and the version history.

- `"anthropic-beta": optional array of AnthropicBeta`

  Although the header is typed as optional, this endpoint is in beta, so requests must include `agent-memory-2026-07-22` or `managed-agents-2026-04-01` in it.

  - `string`

  - `"computer-use-2024-10-22"`

  - `"computer-use-2025-01-24"`

  - `"output-128k-2025-02-19"`

  - `"mcp-client-2025-04-04"`

  - `"mcp-client-2025-11-20"`

  - `"dev-full-thinking-2025-05-14"`

  - `"interleaved-thinking-2025-05-14"`

  - `"code-execution-2025-05-22"`

  - `"context-1m-2025-08-07"`

  - `"context-management-2025-06-27"`

  - `"model-context-window-exceeded-2025-08-26"`

  - `"fast-mode-2026-02-01"`

  - `"output-300k-2026-03-24"`

  - `"user-profiles-2026-03-24"`

  - `"user-profiles-2026-08-18"`

  - `"user-profiles-2026-09-04"`

  - `"advisor-tool-2026-03-01"`

  - `"managed-agents-2026-04-01"`

  - `"dreaming-2026-04-21"`

  - `"thinking-token-count-2026-05-13"`

  - `"server-side-fallback-2026-06-01"`

  - `"server-side-fallback-2026-07-01"`

  - `"fallback-credit-2026-06-01"`

  - `"fallback-credit-2026-07-01"`

  - `"agent-memory-2026-07-22"`

  - `"mid-conversation-tool-changes-2026-07-01"`

  - `"compact-2026-01-12"`

  - `"computer-use-2025-11-24"`

  - `"mcp-tunnels-2026-06-22"`

  - `"structured-outputs-2025-11-13"`

  - `"task-budgets-2026-03-13"`

  - `"thinking-display-updates-2026-08-18"`

  - `"mid-conversation-output-config-2026-07-01"`

  - `"thinking-binding-controls-2026-08-01"`

  - `"mid-conversation-system-clear-at-2026-08-21"`

  - `"compact-2026-09-04"`

  - `"inline-tools-2026-09-15"`

  - `"mcp-client-2026-09-15"`

  - `"ce-plugins-2026-09-01"`

  - `"spend-limit-reads-2026-09-26"`

  - `"telemetry-destinations-2026-08-11"`

  - `"webhooks-2026-10-07"`

  - `"admin-user-sign-out-2026-10-08"`

  - `"message-threads-2026-08-12"`

  - `"analytics-usage-cost-2026-08-24"`

  - `"experimental-claude-tag-2026-10-21"`

  - `"admin-ip-allowlist-2026-10-22"`

  - `"ce-claude-code-managed-settings-2026-10-06"`

  - `"ce-connectors-2026-09-16"`

  - `"ce-project-tags-2026-10-09"`

  - `"efs-2026-10-01"`

  - `"google-managed-data-controls-2026-09-01"`

  - `"mcp-client-2026-11-21"`

  - `"platform-efs-attestation-2026-11-05"`

  - `"resumption-2026-10-08"`

  - `"thinking-display-titles-2026-12-01"`

  - `"user-profiles-billing-2026-10-01"`

- `"anthropic-workspace-id": optional string`

  Selects the Workspace for this request. The value is a Workspace ID (for example, `wrkspc_011CZkZaBF1tNoB5wlCeusgy`).

  The header is needed only for credentials that can act on more than one Workspace. A credential that belongs to a specific Workspace may omit it; if the header is sent, its value must match that Workspace.
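
The header rules above can be sketched as a small shell function that always sends the beta header and adds the Workspace header only when an ID is given. The function name `memory_store_headers` is hypothetical, and the version and beta values are the ones used in this page's request examples.

```bash
# Hypothetical helper: print one request header per line.
# Usage: memory_store_headers [WORKSPACE_ID]
memory_store_headers() {
  printf '%s\n' 'anthropic-version: 2026-10-21'
  # Required while the endpoint is in beta; managed-agents-2026-04-01 also works.
  printf '%s\n' 'anthropic-beta: agent-memory-2026-07-22'
  # Needed only for credentials that can act on more than one Workspace.
  if [ -n "${1:-}" ]; then
    printf 'anthropic-workspace-id: %s\n' "$1"
  fi
}

memory_store_headers wrkspc_011CZkZaBF1tNoB5wlCeusgy
```

curl 7.55.0 and later can read headers from a file, one per line, with `-H @filename`, so the output can be saved once and reused across requests.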

## Body parameters

- `name: string`

  The name of the memory store, 1 to 255 characters long, without control characters. Names don't have to be unique in a workspace.

  In a session, the store's directory name under `/mnt/memory/` is derived from this name: the name is lowercased, and every run of characters other than ASCII letters and digits becomes one hyphen. The session's memory store resource gives the exact path in `mount_path`.

  See the [memory guide](https://platform.claude.com/docs/en/managed-agents/memory?sdk=http#how-the-agent-accesses-memory) to learn more about how agents access memory stores.

  minLength: 1, maxLength: 255

- `description: optional string`

  A free-text description of what the store contains, up to 1,024 characters. It is included in the agent's system prompt when the store is attached, so word it to be useful to the agent.

  maxLength: 1024

- `metadata: optional map[string]`

  Key-value pairs for your own use, such as the end user that the store belongs to. The agent doesn't see them.

  A store has at most 16 pairs. Keys are 1 to 64 characters long, and values are at most 512 characters long.
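
The limits and the directory-naming rule above can be checked locally before sending a request. This is a minimal sketch: `check_store_fields`, `mount_slug`, the `KEY=VALUE` argument format, and the sample values are hypothetical, and it assumes Bash in a UTF-8 locale so that `${#var}` counts characters rather than bytes.

```bash
# Hypothetical helper: check the documented body limits.
# Usage: check_store_fields NAME DESCRIPTION [KEY=VALUE ...]
check_store_fields() {
  local name="$1" description="$2" pair key value
  shift 2

  # Assumption: ${#var} counts characters (Bash, UTF-8 locale).
  if [ "${#name}" -lt 1 ] || [ "${#name}" -gt 255 ]; then
    echo 'name must be 1 to 255 characters long' >&2
    return 1
  fi
  case "$name" in
    *[[:cntrl:]]*)
      echo 'name must not contain control characters' >&2
      return 1
      ;;
  esac
  if [ "${#description}" -gt 1024 ]; then
    echo 'description must be at most 1,024 characters long' >&2
    return 1
  fi

  # The remaining arguments are the metadata pairs.
  if [ "$#" -gt 16 ]; then
    echo 'metadata must have at most 16 pairs' >&2
    return 1
  fi
  for pair in "$@"; do
    key="${pair%%=*}"  # text before the first "="
    value="${pair#*=}" # text after the first "="
    if [ "${#key}" -lt 1 ] || [ "${#key}" -gt 64 ] || [ "${#value}" -gt 512 ]; then
      echo "invalid metadata pair for key: $key" >&2
      return 1
    fi
  done
  return 0
}

# Hypothetical helper: lowercase the name, then collapse each run of
# characters other than ASCII letters and digits into one hyphen.
mount_slug() {
  printf '%s' "$1" | LC_ALL=C tr '[:upper:]' '[:lower:]' | LC_ALL=C tr -cs 'a-z0-9' '-'
}

if check_store_fields 'Customer Support: EU' 'Notes on EU tickets' 'end_user=user-123'; then
  printf '/mnt/memory/%s\n' "$(mount_slug 'Customer Support: EU')"
  # prints /mnt/memory/customer-support-eu
fi
```

Treat the slug as a preview only. Different names can produce the same slug, and this page doesn't say how leading or trailing hyphens are handled, so read `mount_path` for the real directory.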

## Returns

- `BetaManagedAgentsMemoryStore object`

  A `memory_store`: a named container for agent memories, scoped to a workspace. Attach a store to a session via `resources[]` to mount it as a directory the agent can read and write.

  - `type: "memory_store"`

  - `id: string`

    The unique ID of the memory store (`memstore_...`). Use it to attach the store to a session.

  - `archived_at: string or null`

    When the memory store was archived, as an RFC 3339 timestamp, or `null` if it hasn't been archived.

    Archiving can't be undone. You can't attach an archived store to new sessions, update it, or create or update its memories. You can still read and delete its memories, redact their versions, and delete the store.

    See the [memory guide](https://platform.claude.com/docs/en/managed-agents/memory?sdk=http#archive-a-store) to learn more about archiving.

    format: date-time

  - `created_at: string`

    When the memory store was created, as an RFC 3339 timestamp.

    format: date-time

  - `description: string`

    A free-text description of what the store contains, up to 1,024 characters. It is included in the agent's system prompt when the store is attached, so word it to be useful to the agent. The value is an empty string when unset.

  - `metadata: map[string]`

    Key-value pairs for your own use, such as the end user that the store belongs to.

    A store has at most 16 pairs. Keys are 1 to 64 characters long, and values are at most 512 characters long. You can't filter lists by metadata.

  - `name: string`

    The human-readable name of the store, 1 to 255 characters long. The store's mount-path slug under `/mnt/memory/` is derived from this name.

  - `updated_at: string`

    When the memory store was last changed, as an RFC 3339 timestamp.

    Changing the store's `name`, `description`, or `metadata` updates this timestamp, and so does archiving the store. Changes to the store's memories don't.

    format: date-time
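
The `archived_at` rules can be sketched as a client-side guard that decides whether an operation is still possible. The function name and the operation labels (such as `read-memory`) are hypothetical names for the actions listed above, not API identifiers.

```bash
# Hypothetical helper: succeed if OPERATION is possible on the store.
# Usage: allowed_on_store ARCHIVED_AT OPERATION
# Pass the literal string "null" when the store isn't archived.
allowed_on_store() {
  local archived_at="$1" operation="$2"

  # The archiving restrictions don't apply to an active store.
  if [ "$archived_at" = 'null' ]; then
    return 0
  fi

  # Hypothetical labels for the operations that remain possible after archiving,
  # then for the operations that archiving rules out.
  case "$operation" in
    read-memory | delete-memory | redact-version | delete-store) return 0 ;;
    attach-to-new-session | create-memory | update-memory | update-store) return 1 ;;
    *) return 2 ;; # not covered by the rules listed above
  esac
}

if allowed_on_store '2019-12-27T18:11:19.117Z' update-store; then
  echo 'allowed'
else
  echo 'refused' # prints refused
fi
```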

## Example

```bash
curl https://api.anthropic.com/v1/memory_stores \
    -H 'Content-Type: application/json' \
    -H 'anthropic-version: 2026-10-21' \
    -H 'anthropic-beta: agent-memory-2026-07-22' \
    -H "Authorization: Bearer $ANTHROPIC_API_KEY" \
    -d '{
          "name": "x"
        }'
```

### Response (200)

```json
{
  "id": "id",
  "archived_at": "2019-12-27T18:11:19.117Z",
  "created_at": "2019-12-27T18:11:19.117Z",
  "description": "description",
  "metadata": {
    "foo": "string"
  },
  "name": "name",
  "type": "memory_store",
  "updated_at": "2019-12-27T18:11:19.117Z"
}
```
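
The request above sets only `name`. A sketch that also sets `description` and `metadata` might look like this; the function names and all field values are hypothetical, and the URL and headers are copied from the request above.

```bash
# Hypothetical request body that sets all three body parameters.
store_body() {
  cat <<'JSON'
{
  "name": "Customer Support Notes",
  "description": "Resolved support tickets and customer preferences. Check before answering.",
  "metadata": {
    "end_user": "user-123"
  }
}
JSON
}

# Hypothetical helper: send the body and print the JSON response.
# --fail makes curl exit non-zero on an HTTP error status.
create_memory_store() {
  store_body | curl https://api.anthropic.com/v1/memory_stores \
    --silent --show-error --fail \
    -H 'Content-Type: application/json' \
    -H 'anthropic-version: 2026-10-21' \
    -H 'anthropic-beta: agent-memory-2026-07-22' \
    -H "Authorization: Bearer $ANTHROPIC_API_KEY" \
    --data-binary @- # read the request body from standard input
}
```

If `jq` is installed, `store_id=$(create_memory_store | jq -r '.id')` captures the `memstore_...` ID needed to attach the store to a session.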

## Example (Claude Platform on AWS)

```bash
curl "https://aws-external-anthropic.${AWS_REGION}.api.aws/v1/memory_stores" \
    -H 'Content-Type: application/json' \
    -H 'anthropic-version: 2026-10-21' \
    -H 'anthropic-beta: agent-memory-2026-07-22' \
    --aws-sigv4 "aws:amz:${AWS_REGION}:aws-external-anthropic" \
    --user "${AWS_ACCESS_KEY_ID}:${AWS_SECRET_ACCESS_KEY}" \
    -H "x-amz-security-token: $AWS_SESSION_TOKEN" \
    -H "anthropic-workspace-id: $ANTHROPIC_AWS_WORKSPACE_ID" \
    -d '{
          "name": "x"
        }'
```
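
In AWS Signature Version 4, the session token accompanies only temporary credentials. Assuming this endpoint follows that convention, a variant of the request can add the token header only when `AWS_SESSION_TOKEN` is set; the function name `create_memory_store_aws` is hypothetical.

```bash
# Hypothetical helper: create a store through Claude Platform on AWS.
create_memory_store_aws() {
  # Collect the signing options in the positional parameters.
  set -- \
    --aws-sigv4 "aws:amz:${AWS_REGION}:aws-external-anthropic" \
    --user "${AWS_ACCESS_KEY_ID}:${AWS_SECRET_ACCESS_KEY}"

  # Assumption: the token header is needed only for temporary credentials.
  if [ -n "${AWS_SESSION_TOKEN:-}" ]; then
    set -- "$@" -H "x-amz-security-token: ${AWS_SESSION_TOKEN}"
  fi

  curl "https://aws-external-anthropic.${AWS_REGION}.api.aws/v1/memory_stores" \
    -H 'Content-Type: application/json' \
    -H 'anthropic-version: 2026-10-21' \
    -H 'anthropic-beta: agent-memory-2026-07-22' \
    -H "anthropic-workspace-id: ${ANTHROPIC_AWS_WORKSPACE_ID}" \
    "$@" \
    -d '{"name": "x"}'
}
```

The `--aws-sigv4` option requires curl 7.75.0 or later.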

## Example (Google Cloud, Anthropic managed)

```bash
curl "https://claude.googleapis.com/v1/projects/${ANTHROPIC_GOOGLE_CLOUD_PROJECT}/locations/global/workspaces/${ANTHROPIC_GOOGLE_CLOUD_WORKSPACE_ID}/invoke/v1/memory_stores" \
    -H 'Content-Type: application/json' \
    -H 'anthropic-version: 2026-10-21' \
    -H 'anthropic-beta: agent-memory-2026-07-22' \
    -H "Authorization: Bearer $(gcloud auth application-default print-access-token)" \
    -d '{
          "name": "x"
        }'
```
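
The three platforms share the `/v1/memory_stores` path and differ in the base URL and the authentication. A script that targets more than one of them could select the URL as sketched here; the function name and the platform labels (`anthropic`, `aws`, `google`) are hypothetical, and the URLs are copied from the requests above.

```bash
# Hypothetical helper: print the create endpoint for a platform label.
# Usage: memory_stores_url anthropic|aws|google
memory_stores_url() {
  local base
  case "$1" in
    anthropic)
      base='https://api.anthropic.com'
      ;;
    aws)
      base="https://aws-external-anthropic.${AWS_REGION}.api.aws"
      ;;
    google)
      # The project and Workspace are part of the URL path on Google Cloud.
      base="https://claude.googleapis.com/v1/projects/${ANTHROPIC_GOOGLE_CLOUD_PROJECT}"
      base="${base}/locations/global/workspaces/${ANTHROPIC_GOOGLE_CLOUD_WORKSPACE_ID}/invoke"
      ;;
    *)
      echo "unknown platform: $1" >&2
      return 1
      ;;
  esac
  printf '%s/v1/memory_stores\n' "$base"
}

memory_stores_url anthropic # prints https://api.anthropic.com/v1/memory_stores
```

The function covers only the URL. Each platform still needs its own credentials: an API key, SigV4 signing, or a Google Cloud access token.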