---
title: Create a Message Batch
url: https://platform.claude.com/docs/en/api/beta/messages/batches/create
---

# Create a Message Batch

**POST** `/v1/messages/batches`

Send a batch of Message creation requests.

Use the Message Batches API to process multiple Messages API requests at once. A Message Batch begins processing as soon as it is created and can take up to 24 hours to complete.
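
As a minimal sketch of what a create call might look like over plain HTTP, the snippet below builds a two-item batch with the Python standard library, using the version string `2026-10-21`. The host `api.anthropic.com`, the `x-api-key` authentication header, and the `model` parameter are assumptions not defined in this section. `MODEL_ID`, `YOUR_API_KEY`, and `build_create_request` are hypothetical placeholders.

```python
import json
import urllib.request

BASE_URL = "https://api.anthropic.com"  # assumption: default API host


def build_create_request(requests, api_key):
    """Hypothetical helper: build (but do not send) the create request."""
    body = json.dumps({"requests": requests}).encode("utf-8")
    headers = {
        "content-type": "application/json",
        "x-api-key": api_key,  # assumption: API-key authentication header
        "anthropic-version": "2026-10-21",
    }
    return urllib.request.Request(
        f"{BASE_URL}/v1/messages/batches",
        data=body,
        headers=headers,
        method="POST",
    )


prompts = ["Hello, Claude", "Can you explain LLMs in plain English?"]

# One entry per prompt, each with a unique custom_id and its own params.
batch_requests = [
    {
        "custom_id": f"request-{index}",
        "params": {
            "model": "MODEL_ID",  # hypothetical placeholder for a model name
            "max_tokens": 1024,
            "messages": [{"role": "user", "content": prompt}],
        },
    }
    for index, prompt in enumerate(prompts)
]

request = build_create_request(batch_requests, api_key="YOUR_API_KEY")
```

With real credentials and a real model name, passing `request` to `urllib.request.urlopen` would send it.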

Learn more about the Message Batches API in our [user guide](https://platform.claude.com/docs/en/build-with-claude/batch-processing?sdk=http).
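
Because a batch can take up to 24 hours, a client usually checks on it periodically rather than waiting on the create call. One possible polling loop is sketched below. It assumes the batch object has a `processing_status` field that becomes `"ended"` when processing finishes, which this section does not define. `wait_for_batch` and `fetch_batch` are hypothetical names, with `fetch_batch` standing in for whatever call retrieves the batch.

```python
import time

MAX_WAIT_SECONDS = 24 * 60 * 60  # batches can take up to 24 hours


def wait_for_batch(fetch_batch, batch_id, interval=60.0, timeout=MAX_WAIT_SECONDS):
    """Hypothetical helper: poll until the batch ends or the timeout passes."""
    deadline = time.monotonic() + timeout
    while True:
        batch = fetch_batch(batch_id)
        # Assumption: "ended" in processing_status marks a finished batch.
        if batch["processing_status"] == "ended":
            return batch
        if time.monotonic() >= deadline:
            raise TimeoutError(f"batch {batch_id} did not end in time")
        time.sleep(interval)


# A stub fetcher simulates two in-progress checks followed by completion.
statuses = iter(["in_progress", "in_progress", "ended"])


def fake_fetch(batch_id):
    return {"id": batch_id, "processing_status": next(statuses)}


result = wait_for_batch(fake_fetch, "example-batch", interval=0)
print(result["processing_status"])  # prints "ended"
```

Passing the fetcher in as an argument keeps the loop independent of any particular HTTP client.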

## Headers

- `"anthropic-version": optional string`

  The version of the Claude API you want to use.

  Read more about [versioning and our version history](https://platform.claude.com/docs/en/api/versioning?sdk=http).

- `"anthropic-beta": optional array of AnthropicBeta`

  Optional header to specify the beta version(s) you want to use.

  - `string`

  - `"computer-use-2024-10-22"`

  - `"computer-use-2025-01-24"`

  - `"output-128k-2025-02-19"`

  - `"mcp-client-2025-04-04"`

  - `"mcp-client-2025-11-20"`

  - `"dev-full-thinking-2025-05-14"`

  - `"interleaved-thinking-2025-05-14"`

  - `"code-execution-2025-05-22"`

  - `"context-1m-2025-08-07"`

  - `"context-management-2025-06-27"`

  - `"model-context-window-exceeded-2025-08-26"`

  - `"fast-mode-2026-02-01"`

  - `"output-300k-2026-03-24"`

  - `"user-profiles-2026-03-24"`

  - `"user-profiles-2026-08-18"`

  - `"user-profiles-2026-09-04"`

  - `"advisor-tool-2026-03-01"`

  - `"managed-agents-2026-04-01"`

  - `"dreaming-2026-04-21"`

  - `"thinking-token-count-2026-05-13"`

  - `"server-side-fallback-2026-06-01"`

  - `"server-side-fallback-2026-07-01"`

  - `"fallback-credit-2026-06-01"`

  - `"fallback-credit-2026-07-01"`

  - `"agent-memory-2026-07-22"`

  - `"mid-conversation-tool-changes-2026-07-01"`

  - `"compact-2026-01-12"`

  - `"computer-use-2025-11-24"`

  - `"mcp-tunnels-2026-06-22"`

  - `"structured-outputs-2025-11-13"`

  - `"task-budgets-2026-03-13"`

  - `"thinking-display-updates-2026-08-18"`

  - `"mid-conversation-output-config-2026-07-01"`

  - `"thinking-binding-controls-2026-08-01"`

  - `"mid-conversation-system-clear-at-2026-08-21"`

  - `"compact-2026-09-04"`

  - `"inline-tools-2026-09-15"`

  - `"mcp-client-2026-09-15"`

  - `"ce-plugins-2026-09-01"`

  - `"spend-limit-reads-2026-09-26"`

  - `"telemetry-destinations-2026-08-11"`

  - `"webhooks-2026-10-07"`

  - `"admin-user-sign-out-2026-10-08"`

  - `"message-threads-2026-08-12"`

  - `"analytics-usage-cost-2026-08-24"`

  - `"experimental-claude-tag-2026-10-21"`

  - `"admin-ip-allowlist-2026-10-22"`

  - `"ce-claude-code-managed-settings-2026-10-06"`

  - `"ce-connectors-2026-09-16"`

  - `"ce-project-tags-2026-10-09"`

  - `"efs-2026-10-01"`

  - `"google-managed-data-controls-2026-09-01"`

  - `"mcp-client-2026-11-21"`

  - `"platform-efs-attestation-2026-11-05"`

  - `"resumption-2026-10-08"`

  - `"thinking-display-titles-2026-12-01"`

  - `"user-profiles-billing-2026-10-01"`

- `"anthropic-user-profile-id": optional string`

  The user profile ID to attribute the requests in this batch to. Use it when acting on behalf of a party other than your organization. It applies to every request in the batch; an individual request whose `user_profile_id` body field conflicts with this header results in an error.

- `"anthropic-workspace-id": optional string`

  Optional header to select the Workspace for this request. The value is a Workspace ID (for example, `wrkspc_011CZkZaBF1tNoB5wlCeusgy`).

  Only needed for credentials that can act on more than one Workspace. A credential that belongs to a specific Workspace may omit it; if sent, it must match that Workspace.
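
The optional headers above can be assembled as in the following sketch, which also flags requests that would conflict with the batch-level user profile. It assumes that multiple beta names are sent as one comma-separated value and that `user_profile_id` sits inside each request's `params`; neither detail is stated in this section. Both helper names and the profile IDs are hypothetical.

```python
def build_optional_headers(version=None, betas=(), user_profile_id=None, workspace_id=None):
    """Hypothetical helper: include only the headers that have a value."""
    candidates = {
        "anthropic-version": version,
        # Assumption: several betas are joined into one comma-separated value.
        "anthropic-beta": ",".join(betas) or None,
        "anthropic-user-profile-id": user_profile_id,
        "anthropic-workspace-id": workspace_id,
    }
    return {name: value for name, value in candidates.items() if value is not None}


def find_profile_conflicts(requests, headers):
    """Hypothetical helper: list custom_ids that disagree with the header."""
    header_value = headers.get("anthropic-user-profile-id")
    if header_value is None:
        return []
    return [
        item["custom_id"]
        for item in requests
        # Assumption: user_profile_id is a field of params; absent means no conflict.
        if item["params"].get("user_profile_id", header_value) != header_value
    ]


headers = build_optional_headers(
    betas=["context-management-2025-06-27", "compact-2026-01-12"],
    user_profile_id="profile-a",  # hypothetical ID
)
requests = [
    {"custom_id": "r1", "params": {}},
    {"custom_id": "r2", "params": {"user_profile_id": "profile-b"}},
]
print(find_profile_conflicts(requests, headers))  # prints ['r2']
```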

## Body parameters
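
Several limits in this section can be checked locally before a batch is submitted. The sketch below covers only the `requests` count, the `custom_id` pattern and uniqueness rule, the `max_tokens` minimum, and the message limit; it is not a full schema validator. It also pairs out-of-order results with their requests, assuming each result carries the original `custom_id`. Both function names are hypothetical.

```python
import re

CUSTOM_ID = re.compile(r"[a-zA-Z0-9_-]{1,64}")
MAX_REQUESTS = 100_000
MAX_MESSAGES = 100_000


def validate_batch(requests):
    """Hypothetical helper: return a list of problems found in the batch."""
    errors = []
    if not 1 <= len(requests) <= MAX_REQUESTS:
        errors.append(f"requests must contain 1 to {MAX_REQUESTS} items")
    seen = set()
    for index, item in enumerate(requests):
        where = f"requests[{index}]"
        custom_id = item.get("custom_id", "")
        # fullmatch anchors the pattern at both ends of the string.
        if not CUSTOM_ID.fullmatch(custom_id):
            errors.append(f"{where}: invalid custom_id {custom_id!r}")
        elif custom_id in seen:
            errors.append(f"{where}: duplicate custom_id {custom_id!r}")
        seen.add(custom_id)
        params = item.get("params", {})
        max_tokens = params.get("max_tokens")
        if max_tokens is None or max_tokens < 0:
            errors.append(f"{where}: max_tokens must be at least 0")
        if len(params.get("messages", [])) > MAX_MESSAGES:
            errors.append(f"{where}: too many messages")
    return errors


def pair_results(requests, results):
    """Hypothetical helper: return (request, result) pairs in request order."""
    # Assumption: each result object includes the request's custom_id.
    by_id = {result["custom_id"]: result for result in results}
    return [(item, by_id.get(item["custom_id"])) for item in requests]


params = {"max_tokens": 256, "messages": [{"role": "user", "content": "Hi"}]}
draft = [
    {"custom_id": "q-1", "params": params},
    {"custom_id": "q-1", "params": params},
    {"custom_id": "bad id", "params": params},
]
for problem in validate_batch(draft):
    print(problem)
# requests[1]: duplicate custom_id 'q-1'
# requests[2]: invalid custom_id 'bad id'
```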

- `requests: array of object`

  List of requests for prompt completion. Each is an individual request to create a Message.

  minItems: 1, maxItems: 100000

  - `custom_id: string`

    Developer-provided ID for each request in a Message Batch. Use it to match results to requests, as results may be returned out of request order.

    Must be unique for each request within the Message Batch.

    minLength: 1, maxLength: 64, pattern: ^[a-zA-Z0-9_-]{1,64}$

  - `params: object`

    Messages API creation parameters for the individual request.

    See the [Messages API reference](https://platform.claude.com/docs/en/api/messages?sdk=http) for full documentation on available parameters.

    - `max_tokens: number`

      The maximum number of tokens to generate before stopping.

      Note that our models may stop _before_ reaching this maximum. The limit applies to each call to the requested model. A request that uses server tools can call the model more than once, so `usage.output_tokens` can exceed `max_tokens`.

      Set to `0` to populate the [prompt cache](https://platform.claude.com/docs/en/build-with-claude/prompt-caching?sdk=http#pre-warming-the-cache) without generating a response.

      Different models have different maximum values for this parameter. See [models](https://platform.claude.com/docs/en/about-claude/models/overview?sdk=http) for details.

      minimum: 0

    - `messages: array of BetaMessageParam`

      Input messages.

      Our models are trained to operate on alternating `user` and `assistant` conversational turns. When creating a new `Message`, you specify the prior conversational turns with the `messages` parameter, and the model then generates the next `Message` in the conversation. Consecutive `user` or `assistant` turns in your request will be combined into a single turn.

      Each input message must be an object with a `role` and `content`. You can specify a single `user`-role message, or you can include multiple `user` and `assistant` messages.

      If the final message uses the `assistant` role, the response content will continue immediately from the content in that message. This technique, called prefill, can be used to constrain part of the model's response. On models that don't support prefill, creating a message that ends with a partial `assistant` response returns a 400 error. See [Prefill not supported](https://platform.claude.com/docs/en/api/errors?sdk=http#prefill-not-supported).

      Example with a single `user` message:

      ```json
      [{"role": "user", "content": "Hello, Claude"}]
      ```

      Example with multiple conversational turns:

      ```json
      [
        {"role": "user", "content": "Hello there."},
        {"role": "assistant", "content": "Hi, I'm Claude. How can I help you?"},
        {"role": "user", "content": "Can you explain LLMs in plain English?"},
      ]
      ```

      Example with a partially-filled response from Claude, for models that support prefill:

      ```json
      [
        {"role": "user", "content": "What's the Greek name for Sun? (A) Sol (B) Helios (C) Sun"},
        {"role": "assistant", "content": "The best answer is ("},
      ]
      ```

      Each input message `content` may be either a single `string` or an array of content blocks, where each block has a specific `type`. Using a `string` for `content` is shorthand for an array of one content block of type `"text"`. The following input messages are equivalent:

      ```json
      {"role": "user", "content": "Hello, Claude"}
      ```

      ```json
      {"role": "user", "content": [{"type": "text", "text": "Hello, Claude"}]}
      ```

      See [input examples](https://platform.claude.com/docs/en/build-with-claude/working-with-messages?sdk=http).

      To include a [system prompt](https://platform.claude.com/docs/en/build-with-claude/prompt-engineering/claude-prompting-best-practices?sdk=http#give-claude-a-role), use the top-level `system` parameter.

      There is a limit of 100,000 messages in a single request.

      - `BetaUserMessageParam object`

        - `content: BetaMessageContentParam`

          - `string`

          - `array of BetaContentBlockParam`

            - `BetaTextBlockParam object`

              - `type: "text"`

              - `text: string`

                minLength: 1

              - `cache_control: optional BetaCacheControlEphemeral or null`

                Create a cache control breakpoint at this content block.

                - `type: "ephemeral"`

                - `ttl: optional "5m" or "1h"`

                  The time-to-live for the cache control breakpoint.

                  This may be one of the following values:

                  - `5m`: 5 minutes
                  - `1h`: 1 hour

                  Defaults to `5m`. See [prompt caching pricing](https://platform.claude.com/docs/en/build-with-claude/prompt-caching?sdk=http) for details.

                  - `"5m"`

                  - `"1h"`

              - `citations: optional array of BetaTextCitationParam or null`

                - `BetaCitationCharLocationParam object`

                  - `type: "char_location"`

                  - `cited_text: string`

                  - `document_index: number`

                    minimum: 0

                  - `document_title: string or null`

                    minLength: 1, maxLength: 500

                  - `end_char_index: number`

                  - `start_char_index: number`

                    minimum: 0

                - `BetaCitationPageLocationParam object`

                  - `type: "page_location"`

                  - `cited_text: string`

                  - `document_index: number`

                    minimum: 0

                  - `document_title: string or null`

                    minLength: 1, maxLength: 500

                  - `end_page_number: number`

                  - `start_page_number: number`

                    minimum: 1

                - `BetaCitationContentBlockLocationParam object`

                  - `type: "content_block_location"`

                  - `cited_text: string`

                    The full text of the cited block range, concatenated.

                    Always equals the contents of `content[start_block_index:end_block_index]` joined together. The text block is the minimal citable unit; this field is never a substring of a single block. Not counted toward output tokens, and not counted toward input tokens when sent back in subsequent turns.

                  - `document_index: number`

                    minimum: 0

                  - `document_title: string or null`

                    minLength: 1, maxLength: 500

                  - `end_block_index: number`

                    Exclusive 0-based end index of the cited block range in the source's `content` array.

                    Always greater than `start_block_index`; a single-block citation has `end_block_index = start_block_index + 1`.

                  - `start_block_index: number`

                    0-based index of the first cited block in the source's `content` array.

                    minimum: 0

                - `BetaCitationWebSearchResultLocationParam object`

                  - `type: "web_search_result_location"`

                  - `cited_text: string`

                  - `encrypted_index: string`

                  - `title: string or null`

                    minLength: 1, maxLength: 512

                  - `url: string`

                    minLength: 1

                - `BetaCitationSearchResultLocationParam object`

                  - `type: "search_result_location"`

                  - `cited_text: string`

                    The full text of the cited block range, concatenated.

                    Always equals the contents of `content[start_block_index:end_block_index]` joined together. The text block is the minimal citable unit; this field is never a substring of a single block. Not counted toward output tokens, and not counted toward input tokens when sent back in subsequent turns.

                  - `end_block_index: number`

                    Exclusive 0-based end index of the cited block range in the source's `content` array.

                    Always greater than `start_block_index`; a single-block citation has `end_block_index = start_block_index + 1`.

                  - `search_result_index: number`

                    0-based index of the cited search result among all `search_result` content blocks in the request, in the order they appear across messages and tool results.

                    Counted separately from `document_index`; server-side web search results are not included in this count.

                    minimum: 0

                  - `source: string`

                  - `start_block_index: number`

                    0-based index of the first cited block in the source's `content` array.

                    minimum: 0

                  - `title: string or null`

            - `BetaImageBlockParam object`

              - `type: "image"`

              - `source: BetaBase64ImageSource or BetaURLImageSource or BetaFileImageSource`

                - `BetaBase64ImageSource object`

                  - `type: "base64"`

                  - `data: string`

                    format: byte

                  - `media_type: "image/jpeg" or "image/png" or "image/gif" or "image/webp"`

                    - `"image/jpeg"`

                    - `"image/png"`

                    - `"image/gif"`

                    - `"image/webp"`

                - `BetaURLImageSource object`

                  - `type: "url"`

                  - `url: string`

                - `BetaFileImageSource object`

                  - `type: "file"`

                  - `file_id: string`

              - `cache_control: optional BetaCacheControlEphemeral or null`

                Create a cache control breakpoint at this content block.

              - `transformations: optional BetaImageTransformationsParam or null`

                Configures the transformations the server applies to this image before the model observes it. Each key names a condition that triggers a transformation; its value selects the transformation applied. Omitted keys keep their default behavior, and an empty object is equivalent to omitting the field.

                - `oversized_image: optional "downsize" or "error"`

                  What the server does when this image exceeds the model's maximum image size. `"downsize"` (the default) scales the image down to fit, which changes the dimensions the model observes without notifying you. `"error"` never scales the image down; it instead rejects the request with a 400 error naming the image's dimensions and the largest dimensions that fit, so you can scale the image deliberately.

                  - `"downsize"`

                  - `"error"`

            - `BetaRequestDocumentBlock object`

              - `type: "document"`

              - `source: BetaBase64PDFSource or BetaPlainTextSource or BetaContentBlockSource or 2 more`

                - `BetaBase64PDFSource object`

                  - `type: "base64"`

                  - `data: string`

                    format: byte

                  - `media_type: "application/pdf"`

                - `BetaPlainTextSource object`

                  - `type: "text"`

                  - `data: string`

                  - `media_type: "text/plain"`

                - `BetaContentBlockSource object`

                  - `type: "content"`

                  - `content: string or array of BetaContentBlockSourceContent`

                    - `string`

                    - `BetaContentBlockSourceContent = array of BetaContentBlockSourceContent`

                      - `BetaTextBlockParam object`

                      - `BetaImageBlockParam object`

                - `BetaURLPDFSource object`

                  - `type: "url"`

                  - `url: string`

                - `BetaFileDocumentSource object`

                  - `type: "file"`

                  - `file_id: string`

              - `cache_control: optional BetaCacheControlEphemeral or null`

                Create a cache control breakpoint at this content block.

              - `citations: optional BetaCitationsConfigParam or null`

                - `enabled: optional boolean`

              - `context: optional string or null`

                minLength: 1

              - `title: optional string or null`

                minLength: 1, maxLength: 500

            - `BetaSearchResultBlockParam object`

              - `type: "search_result"`

              - `content: array of BetaTextBlockParam`

                - `type: "text"`

                - `text: string`

                  minLength: 1

                - `cache_control: optional BetaCacheControlEphemeral or null`

                  Create a cache control breakpoint at this content block.

                - `citations: optional array of BetaTextCitationParam or null`

              - `source: string`

              - `title: string`

              - `cache_control: optional BetaCacheControlEphemeral or null`

                Create a cache control breakpoint at this content block.

              - `citations: optional BetaCitationsConfigParam`

            - `BetaThinkingBlockParam object`

              - `type: "thinking"`

              - `signature: string`

                The `signature` value of this thinking block, exactly as returned by the API in a previous response. Used to verify that the block was generated by Claude.

                Thinking blocks must be passed back unmodified and in their original order; a modified block results in a 400 `invalid_request_error`.

              - `thinking: string`

                The `thinking` text of this block as returned by the API.

            - `BetaRedactedThinkingBlockParam object`

              - `type: "redacted_thinking"`

              - `data: string`

                The `data` value of this redacted thinking block, exactly as returned by the API in a previous response. Opaque and encrypted; pass it back unchanged.

            - `BetaToolUseBlockParam object`

              - `type: "tool_use"`

              - `id: string`

                pattern: ^[a-zA-Z0-9_-]+$

              - `input: map[unknown]`

              - `name: string`

                minLength: 1, maxLength: 200

              - `cache_control: optional BetaCacheControlEphemeral or null`

                Create a cache control breakpoint at this content block.

              - `caller: optional BetaDirectCaller or BetaServerToolCaller or BetaServerToolCaller20260120`

                - `BetaDirectCaller object`

                  Tool invocation directly from the model.

                  - `type: "direct"`

                - `BetaServerToolCaller object`

                  Tool invocation generated by a server-side tool.

                  - `type: "code_execution_20250825"`

                  - `tool_id: string`

                    pattern: ^srvtoolu_[a-zA-Z0-9_]+$

                - `BetaServerToolCaller20260120 object`

                  - `type: "code_execution_20260120"`

                  - `tool_id: string`

                    pattern: ^srvtoolu_[a-zA-Z0-9_]+$

              - `toolset_name: optional string or null`

                For a toolset member `tool_use`, the toolset family this member belongs to.

                minLength: 1, maxLength: 64, pattern: ^[a-zA-Z0-9_-]+$

            - `BetaToolResultBlockParam object`

              - `type: "tool_result"`

              - `tool_use_id: string`

                pattern: ^[a-zA-Z0-9_-]+$

              - `cache_control: optional BetaCacheControlEphemeral or null`

                Create a cache control breakpoint at this content block.

              - `content: optional string or array of BetaTextBlockParam or BetaImageBlockParam or BetaSearchResultBlockParam or 3 more`

                - `string`

                - `array of BetaTextBlockParam or BetaImageBlockParam or BetaSearchResultBlockParam or 3 more`

                  - `BetaTextBlockParam object`

                  - `BetaImageBlockParam object`

                  - `BetaSearchResultBlockParam object`

                  - `BetaRequestDocumentBlock object`

                  - `BetaToolReferenceBlockParam object`

                    Tool reference block that can be included in `tool_result` content.

                    - `type: "tool_reference"`

                    - `tool_name: string`

                      minLength: 1, maxLength: 256, pattern: ^[a-zA-Z0-9_-]{1,256}$

                    - `cache_control: optional BetaCacheControlEphemeral or null`

                      Create a cache control breakpoint at this content block.

                  - `BetaBrowserStateBlockParam object`

                    The caller's browser state after a browser toolset member call: the full inventory of open tabs, which tab is active, and any side effects (tabs opened, download state changes) the call produced.

                    Include at most one per `tool_result`, and only on a non-error result answering a browser toolset member `tool_use`. The server renders the model-visible text from it; the model never sees the raw fields.

                    - `type: "browser_state"`

                    - `tabs: array of BetaBrowserStateTabEntry`

                      All tabs open in the browser after this call — the full inventory, not a delta. May be empty. Whenever non-empty, exactly one entry carries `active: true`.

                      maxItems: 100

                      - `tab_id: string`

                        The caller-assigned identifier for this tab, unique within the inventory.

                        minLength: 1, maxLength: 4096, pattern: ^[^\x00-\x1f\x7f-\x9f\u2028\u2029]*$

                      - `title: string`

                        The title of the page the tab is showing. May be empty.

                        maxLength: 4096, pattern: ^[^\x00-\x1f\x7f-\x9f\u2028\u2029]*$

                      - `url: string`

                        The URL of the page the tab is showing. May be empty.

                        maxLength: 4096, pattern: ^[^\x00-\x1f\x7f-\x9f\u2028\u2029]*$

                      - `active: optional boolean`

                        Whether this tab is the active tab after this call. Whenever `tabs` is non-empty, exactly one entry is marked `active: true`.

                    - `cache_control: optional BetaCacheControlEphemeral or null`

                      Create a cache control breakpoint at this content block.

                    - `state_changes: optional array of BetaBrowserStateChange or null`

                      Tabs opened and download state changes during this call. "Nothing to report" is expressed by omitting the field, never by an empty list.

                      minItems: 1, maxItems: 200

                      - `BetaBrowserStateChangeTabOpened object`

                        A tab that this call opened and that remains open when the call ends. This is the creation delta of the `tabs` inventory, not an event log.

                        Carries only the `tab_id`; the tab's `title` and `url` live on its `tabs` entry, which must include the same `tab_id`. A tab opened during a failed call gets no deferred `tab_opened`; it simply appears in the next result's `tabs` inventory.

                        - `type: "tab_opened"`

                        - `tab_id: string`

                          The `tab_id` of the opened tab, present in `tabs`.

                          minLength: 1, maxLength: 4096, pattern: ^[^\x00-\x1f\x7f-\x9f\u2028\u2029]*$

                      - `BetaBrowserStateChangeDownloadStarted object`

                        A file download that started during this call.

                        - `type: "download_started"`

                        - `download_id: string`

                          The caller-assigned identifier for this download, stable across the state changes reporting it.

                          minLength: 1, maxLength: 4096, pattern: ^[^\x00-\x1f\x7f-\x9f\u2028\u2029]*$

                        - `url: string`

                          The final post-redirect URL the download was served from.

                          maxLength: 4096, pattern: ^[^\x00-\x1f\x7f-\x9f\u2028\u2029]*$

                      - `BetaBrowserStateChangeDownloadCompleted object`

                        A file download that finished during this call, reported with the same `download_id` as its `download_started`. If the download finished during the call that started it, it is reported without a prior `download_started`, because each result carries at most one state change per `download_id`.

                        - `type: "download_completed"`

                        - `download_id: string`

                          The caller-assigned identifier for this download, stable across the state changes reporting it.

                          minLength: 1, maxLength: 4096, pattern: ^[^\x00-\x1f\x7f-\x9f\u2028\u2029]*$

                        - `url: string`

                          The final post-redirect URL the download was served from.

                          maxLength: 4096, pattern: ^[^\x00-\x1f\x7f-\x9f\u2028\u2029]*$

                        - `path: optional string or null`

                          Where the executor saved the file, on the executor's filesystem. Only included when another tool in the same environment can read the file at that path.

                          maxLength: 4096, pattern: ^[^\x00-\x1f\x7f-\x9f\u2028\u2029]*$

                        - `size_bytes: optional number or null`

                          The completed download's size, in bytes.

                          minimum: 0

                      - `BetaBrowserStateChangeDownloadFailed object`

                        A file download that failed — or was cancelled — during this call.

                        - `type: "download_failed"`

                        - `download_id: string`

                          The caller-assigned identifier for this download, stable across the state changes reporting it.

                          minLength: 1, maxLength: 4096, pattern: ^[^\x00-\x1f\x7f-\x9f\u2028\u2029]*$

                        - `url: string`

                          The final post-redirect URL the download was served from.

                          maxLength: 4096, pattern: ^[^\x00-\x1f\x7f-\x9f\u2028\u2029]*$

                        - `error: optional string or null`

                          The failure or cancellation detail, when known.

                          maxLength: 4096, pattern: ^[^\x00-\x1f\x7f-\x9f\u2028\u2029]*$

              - `is_error: optional boolean`

              - `status: optional "running" or "completed" or "failed"`

                The state of the tool call after this result.

                `running` keeps the call open, so that later `user` messages can send more results for it. `running` works only for a call to a custom tool that the request defines, and only when the model made that call directly, not from code execution. The request must then declare the `wait_20261101` tool.

                `completed` and `failed` end the call, and `failed` means the same as `is_error: true`.

                `status` and `is_error` cannot be sent together. Without `status`, the call ends as `failed` if `is_error` is true, and as `completed` otherwise.

                - `"running"`

                - `"completed"`

                - `"failed"`

              - `toolset_name: optional string or null`

                For a toolset member `tool_result`, the toolset family of the paired `tool_use`.

                minLength: 1, maxLength: 64, pattern: ^[a-zA-Z0-9_-]+$

            - `BetaServerToolUseBlockParam object`

              - `type: "server_tool_use"`

              - `id: string`

                pattern: ^srvtoolu_[a-zA-Z0-9_]+$

              - `input: map[unknown]`

              - `name: "advisor" or "web_search" or "web_fetch" or 5 more`

                - `"advisor"`

                - `"web_search"`

                - `"web_fetch"`

                - `"code_execution"`

                - `"bash_code_execution"`

                - `"text_editor_code_execution"`

                - `"tool_search_tool_regex"`

                - `"tool_search_tool_bm25"`

              - `cache_control: optional BetaCacheControlEphemeral or null`

                Create a cache control breakpoint at this content block.

              - `caller: optional BetaDirectCaller or BetaServerToolCaller or BetaServerToolCaller20260120`

                - `BetaDirectCaller object`

                  Tool invocation directly from the model.

                - `BetaServerToolCaller object`

                  Tool invocation generated by a server-side tool.

                - `BetaServerToolCaller20260120 object`

            - `BetaWebSearchToolResultBlockParam object`

              - `type: "web_search_tool_result"`

              - `content: BetaWebSearchToolResultBlockParamContent`

                - `ResultBlock = array of BetaWebSearchResultBlockParam`

                  - `type: "web_search_result"`

                  - `encrypted_content: string`

                  - `title: string`

                  - `url: string`

                  - `page_age: optional string or null`

                - `BetaWebSearchToolRequestErrorObject object`

                  - `type: "web_search_tool_result_error"`

                  - `error_code: BetaWebSearchToolResultErrorCode`

                    - `"invalid_tool_input"`

                    - `"unavailable"`

                    - `"max_uses_exceeded"`

                    - `"too_many_requests"`

                    - `"query_too_long"`

                    - `"request_too_large"`

              - `tool_use_id: string`

                pattern: ^srvtoolu_[a-zA-Z0-9_]+$

              - `cache_control: optional BetaCacheControlEphemeral or null`

                Create a cache control breakpoint at this content block.

              - `caller: optional BetaDirectCaller or BetaServerToolCaller or BetaServerToolCaller20260120`

                - `BetaDirectCaller object`

                  Tool invocation directly from the model.

                - `BetaServerToolCaller object`

                  Tool invocation generated by a server-side tool.

                - `BetaServerToolCaller20260120 object`

            - `BetaWebFetchToolResultBlockParam object`

              - `type: "web_fetch_tool_result"`

              - `content: BetaWebFetchToolResultErrorBlockParam or BetaWebFetchBlockParam`

                - `BetaWebFetchToolResultErrorBlockParam object`

                  - `type: "web_fetch_tool_result_error"`

                  - `error_code: BetaWebFetchToolResultErrorCode`

                    - `"invalid_tool_input"`

                    - `"url_too_long"`

                    - `"url_not_allowed"`

                    - `"url_not_in_prior_context"`

                    - `"url_not_accessible"`

                    - `"unsupported_content_type"`

                    - `"too_many_requests"`

                    - `"max_uses_exceeded"`

                    - `"unavailable"`

                    - `"content_too_large"`

                - `BetaWebFetchBlockParam object`

                  - `type: "web_fetch_result"`

                  - `content: BetaRequestDocumentBlock`

                  - `url: string`

                    URL of the fetched content.

                  - `retrieved_at: optional string or null`

                    ISO 8601 timestamp of when the content was retrieved.

              - `tool_use_id: string`

                pattern: ^srvtoolu_[a-zA-Z0-9_]+$

              - `cache_control: optional BetaCacheControlEphemeral or null`

                Create a cache control breakpoint at this content block.

              - `caller: optional BetaDirectCaller or BetaServerToolCaller or BetaServerToolCaller20260120`

                - `BetaDirectCaller object`

                  Tool invocation directly from the model.

                - `BetaServerToolCaller object`

                  Tool invocation generated by a server-side tool.

                - `BetaServerToolCaller20260120 object`
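
              A minimal sketch of branching on the two `content` variants of this block. The `WebFetchToolResult` type, the `describeFetch` helper, and the ID value are hypothetical; the nested document block is left as `unknown`.

              ```typescript
              // Hypothetical local type mirroring the fields listed above.
              type WebFetchToolResult = {
                type: "web_fetch_tool_result";
                tool_use_id: string;
                content:
                  | { type: "web_fetch_tool_result_error"; error_code: string }
                  | { type: "web_fetch_result"; url: string; content: unknown; retrieved_at?: string | null };
              };

              // Hypothetical helper: `content.type` selects the variant.
              function describeFetch(block: WebFetchToolResult): string {
                return block.content.type === "web_fetch_result"
                  ? `fetched ${block.content.url}`
                  : `failed: ${block.content.error_code}`;
              }

              const fetchError: WebFetchToolResult = {
                type: "web_fetch_tool_result",
                tool_use_id: "srvtoolu_example01", // placeholder matching the pattern above
                content: { type: "web_fetch_tool_result_error", error_code: "url_not_accessible" },
              };
              ```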

            - `BetaAdvisorToolResultBlockParam object`

              - `type: "advisor_tool_result"`

              - `content: BetaAdvisorToolResultErrorParam or BetaAdvisorResultBlockParam or BetaAdvisorRedactedResultBlockParam`

                - `BetaAdvisorToolResultErrorParam object`

                  - `type: "advisor_tool_result_error"`

                  - `error_code: "max_uses_exceeded" or "prompt_too_long" or "too_many_requests" or 4 more`

                    - `"max_uses_exceeded"`

                    - `"prompt_too_long"`

                    - `"too_many_requests"`

                    - `"overloaded"`

                    - `"unavailable"`

                    - `"execution_time_exceeded"`

                    - `"model_not_found"`

                - `BetaAdvisorResultBlockParam object`

                  - `type: "advisor_result"`

                  - `text: string`

                  - `stop_reason: optional string or null`

                - `BetaAdvisorRedactedResultBlockParam object`

                  - `type: "advisor_redacted_result"`

                  - `encrypted_content: string`

                    Opaque blob produced by a prior response; must be round-tripped verbatim.

                  - `stop_reason: optional string or null`

              - `tool_use_id: string`

                pattern: ^srvtoolu_[a-zA-Z0-9_]+$

              - `cache_control: optional BetaCacheControlEphemeral or null`

                Create a cache control breakpoint at this content block.
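
              A minimal sketch of handling a redacted advisor result: the client reads `text` only when it exists and sends the block back untouched. The `AdvisorContent` type, the `readableAdvice` helper, and all values are hypothetical.

              ```typescript
              // Hypothetical local type mirroring the three `content` variants above.
              type AdvisorContent =
                | { type: "advisor_tool_result_error"; error_code: string }
                | { type: "advisor_result"; text: string; stop_reason?: string | null }
                | { type: "advisor_redacted_result"; encrypted_content: string; stop_reason?: string | null };

              // Hypothetical helper: only `advisor_result` carries readable text.
              function readableAdvice(content: AdvisorContent): string | null {
                return content.type === "advisor_result" ? content.text : null;
              }

              // Placeholder block standing in for one taken from a prior response.
              const receivedAdvice = {
                type: "advisor_tool_result",
                tool_use_id: "srvtoolu_example02",
                content: { type: "advisor_redacted_result", encrypted_content: "OPAQUE_BLOB" } as AdvisorContent,
              };

              // Reusing the same object keeps `encrypted_content` verbatim.
              const nextContent = [receivedAdvice];
              ```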

            - `BetaCodeExecutionToolResultBlockParam object`

              - `type: "code_execution_tool_result"`

              - `content: BetaCodeExecutionToolResultBlockParamContent`

                - `BetaCodeExecutionToolResultErrorParam object`

                  - `type: "code_execution_tool_result_error"`

                  - `error_code: BetaCodeExecutionToolResultErrorCode`

                    - `"invalid_tool_input"`

                    - `"unavailable"`

                    - `"too_many_requests"`

                    - `"execution_time_exceeded"`

                - `BetaCodeExecutionResultBlockParam object`

                  - `type: "code_execution_result"`

                  - `content: array of BetaCodeExecutionOutputBlockParam`

                    - `type: "code_execution_output"`

                    - `file_id: string`

                  - `return_code: number`

                  - `stderr: string`

                  - `stdout: string`

                - `BetaEncryptedCodeExecutionResultBlockParam object`

                  The output and exit code of Python code that Claude ran with the code execution tool, with standard output in encrypted form, sent back in a later request.

                  - `type: "encrypted_code_execution_result"`

                  - `content: array of BetaCodeExecutionOutputBlockParam`

                    - `type: "code_execution_output"`

                    - `file_id: string`

                  - `encrypted_stdout: string`

                  - `return_code: number`

                  - `stderr: string`

              - `tool_use_id: string`

                pattern: ^srvtoolu_[a-zA-Z0-9_]+$

              - `cache_control: optional BetaCacheControlEphemeral or null`

                Create a cache control breakpoint at this content block.
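
              A minimal sketch of reading the three `content` variants, assuming a `return_code` of `0` means success. The local types, the `summarizeRun` helper, and the sample values are hypothetical.

              ```typescript
              // Hypothetical local types mirroring the fields listed above.
              type OutputFile = { type: "code_execution_output"; file_id: string };
              type CodeExecutionContent =
                | { type: "code_execution_tool_result_error"; error_code: string }
                | { type: "code_execution_result"; content: OutputFile[]; return_code: number; stderr: string; stdout: string }
                | { type: "encrypted_code_execution_result"; content: OutputFile[]; encrypted_stdout: string; return_code: number; stderr: string };

              // Hypothetical helper that flattens the variants into one summary.
              function summarizeRun(run: CodeExecutionContent): { ok: boolean; stdout: string | null; fileIds: string[] } {
                if (run.type === "code_execution_tool_result_error") {
                  return { ok: false, stdout: null, fileIds: [] };
                }
                return {
                  ok: run.return_code === 0, // assumption: 0 means success
                  // The encrypted variant has no plain-text stdout to read.
                  stdout: run.type === "code_execution_result" ? run.stdout : null,
                  fileIds: run.content.map((file) => file.file_id),
                };
              }

              const runSummary = summarizeRun({
                type: "encrypted_code_execution_result",
                content: [{ type: "code_execution_output", file_id: "file_example" }], // placeholder ID
                encrypted_stdout: "OPAQUE_BLOB",
                return_code: 0,
                stderr: "",
              });
              ```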

            - `BetaBashCodeExecutionToolResultBlockParam object`

              - `type: "bash_code_execution_tool_result"`

              - `content: BetaBashCodeExecutionToolResultErrorParam or BetaBashCodeExecutionResultBlockParam`

                - `BetaBashCodeExecutionToolResultErrorParam object`

                  - `type: "bash_code_execution_tool_result_error"`

                  - `error_code: "invalid_tool_input" or "unavailable" or "too_many_requests" or 2 more`

                    - `"invalid_tool_input"`

                    - `"unavailable"`

                    - `"too_many_requests"`

                    - `"execution_time_exceeded"`

                    - `"output_file_too_large"`

                - `BetaBashCodeExecutionResultBlockParam object`

                  - `type: "bash_code_execution_result"`

                  - `content: array of BetaBashCodeExecutionOutputBlockParam`

                    - `type: "bash_code_execution_output"`

                    - `file_id: string`

                  - `return_code: number`

                  - `stderr: string`

                  - `stdout: string`

              - `tool_use_id: string`

                pattern: ^srvtoolu_[a-zA-Z0-9_]+$

              - `cache_control: optional BetaCacheControlEphemeral or null`

                Create a cache control breakpoint at this content block.

            - `BetaTextEditorCodeExecutionToolResultBlockParam object`

              - `type: "text_editor_code_execution_tool_result"`

              - `content: BetaTextEditorCodeExecutionToolResultErrorParam or BetaTextEditorCodeExecutionViewResultBlockParam or BetaTextEditorCodeExecutionCreateResultBlockParam or BetaTextEditorCodeExecutionStrReplaceResultBlockParam`

                - `BetaTextEditorCodeExecutionToolResultErrorParam object`

                  - `type: "text_editor_code_execution_tool_result_error"`

                  - `error_code: "invalid_tool_input" or "unavailable" or "too_many_requests" or 2 more`

                    - `"invalid_tool_input"`

                    - `"unavailable"`

                    - `"too_many_requests"`

                    - `"execution_time_exceeded"`

                    - `"file_not_found"`

                  - `error_message: optional string or null`

                - `BetaTextEditorCodeExecutionViewResultBlockParam object`

                  - `type: "text_editor_code_execution_view_result"`

                  - `content: string`

                  - `file_type: "text" or "image" or "pdf"`

                    - `"text"`

                    - `"image"`

                    - `"pdf"`

                  - `num_lines: optional number or null`

                  - `start_line: optional number or null`

                  - `total_lines: optional number or null`

                - `BetaTextEditorCodeExecutionCreateResultBlockParam object`

                  - `type: "text_editor_code_execution_create_result"`

                  - `is_file_update: boolean`

                - `BetaTextEditorCodeExecutionStrReplaceResultBlockParam object`

                  - `type: "text_editor_code_execution_str_replace_result"`

                  - `lines: optional array of string or null`

                  - `new_lines: optional number or null`

                  - `new_start: optional number or null`

                  - `old_lines: optional number or null`

                  - `old_start: optional number or null`

              - `tool_use_id: string`

                pattern: ^srvtoolu_[a-zA-Z0-9_]+$

              - `cache_control: optional BetaCacheControlEphemeral or null`

                Create a cache control breakpoint at this content block.
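
              A minimal sketch of displaying a `str_replace` result, assuming `old_start`, `old_lines`, `new_start`, and `new_lines` describe a unified-diff hunk and `lines` holds its body. The `StrReplaceResult` type, the `formatHunk` helper, and the values are hypothetical.

              ```typescript
              // Hypothetical local type mirroring the str_replace variant above.
              type StrReplaceResult = {
                type: "text_editor_code_execution_str_replace_result";
                lines?: string[] | null;
                new_lines?: number | null;
                new_start?: number | null;
                old_lines?: number | null;
                old_start?: number | null;
              };

              // Hypothetical helper. Assumption: the fields follow unified-diff hunk semantics.
              function formatHunk(edit: StrReplaceResult): string {
                const header =
                  `@@ -${edit.old_start ?? 0},${edit.old_lines ?? 0} ` +
                  `+${edit.new_start ?? 0},${edit.new_lines ?? 0} @@`;
                return [header].concat(edit.lines ?? []).join("\n");
              }

              const hunk = formatHunk({
                type: "text_editor_code_execution_str_replace_result",
                old_start: 3,
                old_lines: 1,
                new_start: 3,
                new_lines: 1,
                lines: ["-debug = true", "+debug = false"],
              });
              ```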

            - `BetaToolSearchToolResultBlockParam object`

              - `type: "tool_search_tool_result"`

              - `content: BetaToolSearchToolResultErrorParam or BetaToolSearchToolSearchResultBlockParam`

                - `BetaToolSearchToolResultErrorParam object`

                  - `type: "tool_search_tool_result_error"`

                  - `error_code: "invalid_tool_input" or "unavailable" or "too_many_requests" or "execution_time_exceeded"`

                    - `"invalid_tool_input"`

                    - `"unavailable"`

                    - `"too_many_requests"`

                    - `"execution_time_exceeded"`

                  - `error_message: optional string or null`

                - `BetaToolSearchToolSearchResultBlockParam object`

                  - `type: "tool_search_tool_search_result"`

                  - `tool_references: array of BetaToolReferenceBlockParam`

                    - `type: "tool_reference"`

                    - `tool_name: string`

                      minLength: 1, maxLength: 256, pattern: ^[a-zA-Z0-9_-]{1,256}$

                    - `cache_control: optional BetaCacheControlEphemeral or null`

                      Create a cache control breakpoint at this content block.

              - `tool_use_id: string`

                pattern: ^srvtoolu_[a-zA-Z0-9_]+$

              - `cache_control: optional BetaCacheControlEphemeral or null`

                Create a cache control breakpoint at this content block.
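
              A minimal sketch of listing the tools a search returned through `tool_references`. The `ToolSearchContent` type, the `referencedTools` helper, and the tool names are hypothetical.

              ```typescript
              // Hypothetical local type mirroring the two `content` variants above.
              type ToolSearchContent =
                | { type: "tool_search_tool_result_error"; error_code: string; error_message?: string | null }
                | {
                    type: "tool_search_tool_search_result";
                    tool_references: { type: "tool_reference"; tool_name: string }[];
                  };

              // Hypothetical helper: an error result yields no tool names.
              function referencedTools(content: ToolSearchContent): string[] {
                return content.type === "tool_search_tool_search_result"
                  ? content.tool_references.map((ref) => ref.tool_name)
                  : [];
              }

              const foundTools = referencedTools({
                type: "tool_search_tool_search_result",
                tool_references: [
                  { type: "tool_reference", tool_name: "get_weather" }, // hypothetical tool
                  { type: "tool_reference", tool_name: "get_forecast" }, // hypothetical tool
                ],
              });
              ```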

            - `BetaMCPToolUseBlockParam object`

              - `type: "mcp_tool_use"`

              - `id: string`

                pattern: ^[a-zA-Z0-9_-]+$

              - `input: map[unknown]`

              - `name: string`

              - `server_name: string`

                The name of the MCP server.

              - `cache_control: optional BetaCacheControlEphemeral or null`

                Create a cache control breakpoint at this content block.

            - `BetaRequestMCPToolResultBlockParam object`

              - `type: "mcp_tool_result"`

              - `tool_use_id: string`

                pattern: ^[a-zA-Z0-9_-]+$

              - `cache_control: optional BetaCacheControlEphemeral or null`

                Create a cache control breakpoint at this content block.

              - `content: optional string or array of BetaMCPToolResultContentParam`

                - `string`

                - `BetaMCPToolResultBlockParamContent = array of BetaMCPToolResultContentParam`

                  - `BetaTextBlockParam object`

                  - `BetaMCPToolResultImageBlockParam object`

                    An image from an MCP tool's result, sent back from an earlier response.

                    - `type: "image"`

                    - `source: BetaBase64ImageSource`

                      The image's media type and base64 data.

                      - `BetaBase64ImageSource object`

                    - `transformations: optional BetaImageTransformationsParam or null`

                      Configures the transformations the server applies to this image before the model observes it.

              - `is_error: optional boolean`
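
              A minimal sketch of an `mcp_tool_use` block next to its `mcp_tool_result`, assuming the result's `tool_use_id` repeats the `id` of the call it answers. The server name, tool name, input, and ID are placeholders.

              ```typescript
              // Placeholder call: the server, tool, input, and ID are hypothetical.
              const mcpCall = {
                type: "mcp_tool_use",
                id: "mcptoolu_example01",
                name: "search_docs",
                server_name: "example-server",
                input: { query: "batch limits" },
              };

              const mcpResult = {
                type: "mcp_tool_result",
                tool_use_id: mcpCall.id, // assumption: links the result to the call
                is_error: false,
                // `content` accepts a plain string or an array of text and image blocks.
                content: [{ type: "text", text: "Example result text." }],
              };
              ```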

            - `BetaContainerUploadBlockParam object`

              A content block that represents a file to upload to the container.
              Files uploaded via this block are available in the container's input directory.

              - `type: "container_upload"`

              - `file_id: string`

              - `cache_control: optional BetaCacheControlEphemeral or null`

                Create a cache control breakpoint at this content block.
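
              A minimal sketch of one batch request that carries a `container_upload` block, assuming the code execution tool supplies the container and the file was uploaded earlier. The `custom_id`, model ID, file ID, and prompt are placeholders.

              ```typescript
              // One entry of the batch's `requests` array; all IDs are placeholders.
              const uploadRequest = {
                custom_id: "analyze-csv-1",
                params: {
                  model: "MODEL_ID",
                  max_tokens: 1024,
                  // Assumption: the code execution tool provides the container.
                  tools: [{ type: "code_execution_20250825", name: "code_execution" }],
                  messages: [
                    {
                      role: "user",
                      content: [
                        { type: "text", text: "Summarize the uploaded file." },
                        { type: "container_upload", file_id: "file_example" },
                      ],
                    },
                  ],
                },
              };

              // JSON body for POST /v1/messages/batches.
              const batchBody = JSON.stringify({ requests: [uploadRequest] });
              ```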

            - `BetaCompactionBlockParam object`

              A compaction block containing a summary of previous context.

              Round-trip these blocks from responses to subsequent requests
              to maintain context across compaction boundaries.

              When `content` is `null`, the block represents a failed compaction. The server
              treats such blocks as no-ops. An empty string is not allowed for `content`.
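
              A minimal sketch of these rules as a client-side check. The `CompactionBlock` type, the `compactionState` helper, and the values are hypothetical.

              ```typescript
              // Hypothetical local type covering a subset of the block's fields.
              type CompactionBlock = {
                type: "compaction";
                content: string | null;
                encrypted_content?: string | null;
                signature?: string | null;
              };

              // Hypothetical helper applying the rules for `content`.
              function compactionState(block: CompactionBlock): "summary" | "failed" {
                if (block.content === "") {
                  throw new Error("Empty string content is not allowed.");
                }
                return block.content === null ? "failed" : "summary";
              }

              // Placeholder block standing in for one taken from a response.
              const compaction: CompactionBlock = {
                type: "compaction",
                content: "Summary of earlier turns.",
                encrypted_content: "OPAQUE_BLOB",
                signature: "SIGNATURE",
              };

              // Reusing the object sends every opaque field back unchanged.
              const resentBlocks = [compaction];
              ```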

              - `type: "compaction"`

              - `cache_control: optional BetaCacheControlEphemeral or null`

                Create a cache control breakpoint at this content block.

              - `content: optional string or null`

                Summary of previously compacted content, or `null` if compaction failed.

              - `encrypted_content: optional string or null`

                Opaque metadata from a prior compaction, to be round-tripped verbatim.

              - `signature: optional string or null`

                The block's signature as returned, to be sent back verbatim.

              - `tool_changes: optional array of BetaRequestToolAdditionBlock or BetaRequestToolRemovalBlock or null`

                The tool changes of the compacted range, as the server returned them on this block: the `tool_addition` and `tool_removal` entries that take the request's `tools` to the tool set in effect at the end of the range. Send them back unchanged with the block.

                - `BetaRequestToolAdditionBlock object`

                  Mid-conversation directive to make a tool available.

                  `tool` is a reference to a tool (or MCP toolset) declared in the
                  request's `tools`. Under the `inline-tools-2026-09-15` beta it may
                  instead be a reference to a tool defined earlier in `messages`, or a
                  `tool_definition` object that carries an inline tool definition in
                  `definition` (the same object a `tools` entry holds). An `mcp_toolset`
                  definition also requires `mcp-client-2026-09-15` or a later MCP beta. The tool is
                  offered to the model from this point in the conversation onward.
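
                  A minimal sketch of the three by-reference forms of `tool`. The `ToolChangeRef` type, the `addTool` helper, and the tool and server names are hypothetical.

                  ```typescript
                  // Hypothetical local type covering the by-reference forms of `tool`.
                  type ToolChangeRef =
                    | { type: "tool_reference"; name: string }
                    | { type: "mcp_tool_reference"; server_name: string; name: string }
                    | { type: "mcp_toolset_reference"; server_name: string };

                  // Hypothetical helper that wraps a reference in a `tool_addition` block.
                  function addTool(tool: ToolChangeRef) {
                    return { type: "tool_addition" as const, tool };
                  }

                  // All tool and server names here are placeholders.
                  const additions = [
                    // A tool declared in `tools`, by the name the model calls it.
                    addTool({ type: "tool_reference", name: "get_weather" }),
                    // One MCP tool, by server and remote name rather than `{server}_{name}`.
                    addTool({ type: "mcp_tool_reference", server_name: "example-server", name: "search_docs" }),
                    // Every tool in one MCP server's toolset.
                    addTool({ type: "mcp_toolset_reference", server_name: "example-server" }),
                  ];
                  ```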

                  - `type: "tool_addition"`

                  - `tool: BetaToolChangeToolReference or BetaToolChangeMCPToolReference or BetaToolChangeMCPToolsetReference or BetaToolChangeToolDefinitionParam`

                    - `BetaToolChangeToolReference object`

                      Reference to a single tool, by the name the model uses to call it: a
                      tool declared in `tools` or defined by an earlier `tool_addition`
                      block. Does not accept the composed `{server}_{name}` form the server
                      assigns to MCP-resolved tools; use `mcp_tool_reference` or
                      `mcp_toolset_reference` for those.

                      - `type: "tool_reference"`

                      - `name: string`

                        pattern: ^[a-zA-Z0-9_-]{1,128}$

                    - `BetaToolChangeMCPToolReference object`

                      Reference to a single MCP tool by its server and remote name; the
                      same `server_name`/`name` pair `mcp_tool_use` carries.

                      - `type: "mcp_tool_reference"`

                      - `name: string`

                      - `server_name: string`

                    - `BetaToolChangeMCPToolsetReference object`

                      Reference to every tool in the named MCP server's toolset.

                      - `type: "mcp_toolset_reference"`

                      - `server_name: string`

                    - `BetaToolChangeToolDefinitionParam object`

                      A tool defined by value: `definition` is a `tools` entry (any kind
                      `tools` accepts, an MCP toolset included). An `mcp_toolset` given here
                      also requires `mcp-client-2026-09-15` or a later MCP beta.

                      - `type: "tool_definition"`

                      - `definition: BetaToolUnion`

                        - `BetaTool object`

                          - `type: optional "custom" or null`

                          - `input_schema: object`

                            [JSON schema](https://json-schema.org/draft/2020-12) for this tool's input.

                            This defines the shape of the `input` that your tool accepts and that the model will produce.

                            - `type: "object"`

                            - `properties: optional map[unknown] or null`

                            - `required: optional array of string or null`

                          - `name: string`

                            Name of the tool.

                            This is how the tool will be called by the model and in `tool_use` blocks.

                            minLength: 1, maxLength: 128, pattern: ^[a-zA-Z0-9_-]{1,128}$

                          - `allowed_callers: optional array of "direct" or "code_execution_20250825" or "code_execution_20260120" or "code_execution_20260521"`

                            - `"direct"`

                            - `"code_execution_20250825"`

                            - `"code_execution_20260120"`

                            - `"code_execution_20260521"`

                          - `cache_control: optional BetaCacheControlEphemeral or null`

                            Create a cache control breakpoint at this content block.

                          - `defer_loading: optional boolean`

                            If `true`, the tool is not included in the initial system prompt. It is loaded only when tool search returns it via a `tool_reference`.

                          - `description: optional string`

                            Description of what this tool does.

                            Tool descriptions should be as detailed as possible. The more information that the model has about what the tool is and how to use it, the better it will perform. You can use natural language descriptions to reinforce important aspects of the tool input JSON schema.

                          - `eager_input_streaming: optional boolean or null`

                            Enable eager input streaming for this tool. When `true`, tool input parameters are streamed incrementally as they are generated, and types are inferred on the fly instead of after buffering the full JSON output. When `false`, streaming is disabled for this tool even if the `fine-grained-tool-streaming` beta is active. When `null` (default), the behavior is determined by the beta headers.

                          - `input_examples: optional array of map[unknown]`

                          - `strict: optional boolean`

                            When `true`, guarantees schema validation on tool names and inputs.
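
                          A minimal sketch of a custom tool defined by value inside a `tool_addition` block, assuming the `inline-tools-2026-09-15` beta is enabled. The `get_weather` tool, its schema, and its example input are hypothetical.

                          ```typescript
                          // Hypothetical custom tool; the same object could be a `tools` entry.
                          const weatherTool = {
                            type: "custom",
                            name: "get_weather",
                            description: "Get the current weather for a city, given its name.",
                            input_schema: {
                              type: "object",
                              properties: { city: { type: "string", description: "City name" } },
                              required: ["city"],
                            },
                            input_examples: [{ city: "Paris" }],
                          };

                          // Assumption: the request enables the inline-tools-2026-09-15 beta.
                          const inlineAddition = {
                            type: "tool_addition",
                            tool: { type: "tool_definition", definition: weatherTool },
                          };

                          // Pattern copied from the `name` field.
                          const nameIsValid = /^[a-zA-Z0-9_-]{1,128}$/.test(weatherTool.name);
                          ```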

                        - `BetaToolBash20241022 object`

                          - `type: "bash_20241022"`

                          - `name: "bash"`

                            Name of the tool.

                            This is how the tool will be called by the model and in `tool_use` blocks.

                          - `allowed_callers: optional array of "direct" or "code_execution_20250825" or "code_execution_20260120" or "code_execution_20260521"`

                            - `"direct"`

                            - `"code_execution_20250825"`

                            - `"code_execution_20260120"`

                            - `"code_execution_20260521"`

                          - `cache_control: optional BetaCacheControlEphemeral or null`

                            Create a cache control breakpoint at this content block.

                          - `defer_loading: optional boolean`

                            If `true`, the tool is not included in the initial system prompt. It is loaded only when tool search returns it via a `tool_reference`.

                          - `input_examples: optional array of map[unknown]`

                          - `strict: optional boolean`

                            When `true`, guarantees schema validation on tool names and inputs.

                        - `BetaToolBash20250124 object`

                          - `type: "bash_20250124"`

                          - `name: "bash"`

                            Name of the tool.

                            This is how the tool will be called by the model and in `tool_use` blocks.

                          - `allowed_callers: optional array of "direct" or "code_execution_20250825" or "code_execution_20260120" or "code_execution_20260521"`

                            - `"direct"`

                            - `"code_execution_20250825"`

                            - `"code_execution_20260120"`

                            - `"code_execution_20260521"`

                          - `cache_control: optional BetaCacheControlEphemeral or null`

                            Create a cache control breakpoint at this content block.

                          - `defer_loading: optional boolean`

                            If `true`, the tool is not included in the initial system prompt. It is loaded only when tool search returns it via a `tool_reference`.

                          - `input_examples: optional array of map[unknown]`

                          - `strict: optional boolean`

                            When `true`, guarantees schema validation on tool names and inputs.

                        - `BetaCodeExecutionTool20250522 object`

                          - `type: "code_execution_20250522"`

                          - `name: "code_execution"`

                            Name of the tool.

                            This is how the tool will be called by the model and in `tool_use` blocks.

                          - `allowed_callers: optional array of "direct" or "code_execution_20250825" or "code_execution_20260120" or "code_execution_20260521"`

                            - `"direct"`

                            - `"code_execution_20250825"`

                            - `"code_execution_20260120"`

                            - `"code_execution_20260521"`

                          - `cache_control: optional BetaCacheControlEphemeral or null`

                            Create a cache control breakpoint at this content block.

                          - `defer_loading: optional boolean`

                            If `true`, the tool is not included in the initial system prompt. It is loaded only when tool search returns it via a `tool_reference`.

                          - `strict: optional boolean`

                            When `true`, guarantees schema validation on tool names and inputs.

                        - `BetaCodeExecutionTool20250825 object`

                          - `type: "code_execution_20250825"`

                          - `name: "code_execution"`

                            Name of the tool.

                            This is how the tool will be called by the model and in `tool_use` blocks.

                          - `allowed_callers: optional array of "direct" or "code_execution_20250825" or "code_execution_20260120" or "code_execution_20260521"`

                            - `"direct"`

                            - `"code_execution_20250825"`

                            - `"code_execution_20260120"`

                            - `"code_execution_20260521"`

                          - `cache_control: optional BetaCacheControlEphemeral or null`

                            Create a cache control breakpoint at this content block.

                          - `defer_loading: optional boolean`

                            If `true`, the tool is not included in the initial system prompt. It is loaded only when tool search returns it via a `tool_reference`.

                          - `strict: optional boolean`

                            When `true`, guarantees schema validation on tool names and inputs.

                        - `BetaCodeExecutionTool20260120 object`

                          A `tools` entry for the code execution tool, version `code_execution_20260120`. It adds REPL state persistence to version `code_execution_20250825`.

                          REPL state persistence applies with programmatic tool calling. With it, the Python interpreter state, such as variable bindings, persists across requests that reuse the container.

                          See the [code execution tool guide](https://platform.claude.com/docs/en/agents-and-tools/tool-use/code-execution-tool?sdk=http#tool-versions) to learn what each tool version adds.

                          - `type: "code_execution_20260120"`

                          - `name: "code_execution"`

                            Name of the tool.

                            This is how the tool will be called by the model and in `tool_use` blocks.

                          - `allowed_callers: optional array of "direct" or "code_execution_20250825" or "code_execution_20260120" or "code_execution_20260521"`

                            - `"direct"`

                            - `"code_execution_20250825"`

                            - `"code_execution_20260120"`

                            - `"code_execution_20260521"`

                          - `cache_control: optional BetaCacheControlEphemeral or null`

                            Create a cache control breakpoint at this content block.

                          - `defer_loading: optional boolean`

                            If `true`, the tool is not included in the initial system prompt. It is loaded only when tool search returns it via a `tool_reference`.

                          - `strict: optional boolean`

                            When `true`, guarantees schema validation on tool names and inputs.
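
                          A minimal sketch of a `tools` array for programmatic tool calling, assuming that listing this tool version in another tool's `allowed_callers` lets code running in the container call that tool. The `lookup_order` tool is hypothetical.

                          ```typescript
                          const codeExecutionVersion = "code_execution_20260120";

                          const codeExecutionTool = { type: codeExecutionVersion, name: "code_execution" };

                          // Hypothetical custom tool.
                          const lookupOrderTool = {
                            name: "lookup_order",
                            description: "Look up an order by its ID.",
                            input_schema: {
                              type: "object",
                              properties: { order_id: { type: "string" } },
                              required: ["order_id"],
                            },
                            // Assumption: this value permits calls from code run by that tool version.
                            allowed_callers: [codeExecutionVersion],
                          };

                          const programmaticTools = [codeExecutionTool, lookupOrderTool];
                          ```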

                        - `BetaCodeExecutionTool20260521 object`

                          Code execution tool with REPL state persistence.

                          - `type: "code_execution_20260521"`

                          - `name: "code_execution"`

                            Name of the tool.

                            This is how the tool will be called by the model and in `tool_use` blocks.

                          - `allowed_callers: optional array of "direct" or "code_execution_20250825" or "code_execution_20260120" or "code_execution_20260521"`

                            - `"direct"`

                            - `"code_execution_20250825"`

                            - `"code_execution_20260120"`

                            - `"code_execution_20260521"`

                          - `cache_control: optional BetaCacheControlEphemeral or null`

                            Create a cache control breakpoint at this content block.

                          - `defer_loading: optional boolean`

                            If `true`, the tool is not included in the initial system prompt. It is loaded only when tool search returns it via a `tool_reference`.

                          - `strict: optional boolean`

                            When `true`, guarantees schema validation on tool names and inputs.

                        - `BetaBrowserToolset20260801 object`

                          The browser toolset: a single `tools[]` entry (carrying no
                          `name`) that declares the browser tool family. The model receives
                          the family's tool; any members disabled via `configs` are removed
                          from its schema.

                          - `type: "browser_toolset_20260801"`

                          - `cache_control: optional BetaCacheControlEphemeral or null`

                            Create a cache control breakpoint at this content block.

                          - `configs: optional BetaBrowserToolsetConfigs or null`

                            Sparse per-member overrides, keyed by member name. Absent, `null`, and `{}` are equivalent; a member's defaults apply wherever its key is absent.

                            - `type: optional BetaBrowserTypeConfig or null`

                              `type`'s config overrides.

                              - `defer_loading: optional boolean or null`

                                Defer loading for this member. Must resolve to the same value on every enabled member of the toolset.

                              - `enabled: optional boolean or null`

                                Whether this member is offered to the model. The default varies by member; see the toolset's documentation. A member whose `enabled` resolves to `false` is withheld from the served schema.

                            - `close_tab: optional BetaBrowserCloseTabConfig or null`

                              `close_tab`'s config overrides.

                              - `defer_loading: optional boolean or null`

                                Defer loading for this member. Must resolve to the same value on every enabled member of the toolset.

                              - `enabled: optional boolean or null`

                                Whether this member is offered to the model. The default varies by member; see the toolset's documentation. A member whose `enabled` resolves to `false` is withheld from the served schema.

                            - `double_click: optional BetaBrowserDoubleClickConfig or null`

                              `double_click`'s config overrides.

                              - `defer_loading: optional boolean or null`

                                Defer loading for this member. Must resolve to the same value on every enabled member of the toolset.

                              - `enabled: optional boolean or null`

                                Whether this member is offered to the model. The default varies by member; see the toolset's documentation. A member whose `enabled` resolves to `false` is withheld from the served schema.

                            - `file_upload: optional BetaBrowserFileUploadConfig or null`

                              `file_upload`'s config overrides.

                              - `defer_loading: optional boolean or null`

                                Defer loading for this member. Must resolve to the same value on every enabled member of the toolset.

                              - `enabled: optional boolean or null`

                                Whether this member is offered to the model. The default varies by member; see the toolset's documentation. A member whose `enabled` resolves to `false` is withheld from the served schema.

                            - `find: optional BetaBrowserFindConfig or null`

                              `find`'s config overrides.

                              - `defer_loading: optional boolean or null`

                                Defer loading for this member. Must resolve to the same value on every enabled member of the toolset.

                              - `enabled: optional boolean or null`

                                Whether this member is offered to the model. The default varies by member; see the toolset's documentation. A member whose `enabled` resolves to `false` is withheld from the served schema.

                            - `form_input: optional BetaBrowserFormInputConfig or null`

                              `form_input`'s config overrides.

                              - `defer_loading: optional boolean or null`

                                Defer loading for this member. Must resolve to the same value on every enabled member of the toolset.

                              - `enabled: optional boolean or null`

                                Whether this member is offered to the model. The default varies by member; see the toolset's documentation. A member whose `enabled` resolves to `false` is withheld from the served schema.

                            - `get_page_text: optional BetaBrowserGetPageTextConfig or null`

                              `get_page_text`'s config overrides.

                              - `defer_loading: optional boolean or null`

                                Defer loading for this member. Must resolve to the same value on every enabled member of the toolset.

                              - `enabled: optional boolean or null`

                                Whether this member is offered to the model. The default varies by member; see the toolset's documentation. A member whose `enabled` resolves to `false` is withheld from the served schema.

                            - `hold_key: optional BetaBrowserHoldKeyConfig or null`

                              `hold_key`'s config overrides.

                              - `defer_loading: optional boolean or null`

                                Defer loading for this member. Must resolve to the same value on every enabled member of the toolset.

                              - `enabled: optional boolean or null`

                                Whether this member is offered to the model. The default varies by member; see the toolset's documentation. A member whose `enabled` resolves to `false` is withheld from the schema served to the model.

                            - `hover: optional BetaBrowserHoverConfig or null`

                              `hover`'s config overrides.

                              - `defer_loading: optional boolean or null`

                                Defer loading for this member. Must resolve to the same value on every enabled member of the toolset.

                              - `enabled: optional boolean or null`

                                Whether this member is offered to the model. The default varies by member; see the toolset's documentation. A member whose `enabled` resolves to `false` is withheld from the schema served to the model.

                            - `javascript_exec: optional BetaBrowserJavaScriptExecConfig or null`

                              `javascript_exec`'s config overrides.

                              - `defer_loading: optional boolean or null`

                                Defer loading for this member. Must resolve to the same value on every enabled member of the toolset.

                              - `enabled: optional boolean or null`

                                Whether this member is offered to the model. The default varies by member; see the toolset's documentation. A member whose `enabled` resolves to `false` is withheld from the schema served to the model.

                            - `key: optional BetaBrowserKeyConfig or null`

                              `key`'s config overrides.

                              - `defer_loading: optional boolean or null`

                                Defer loading for this member. Must resolve to the same value on every enabled member of the toolset.

                              - `enabled: optional boolean or null`

                                Whether this member is offered to the model. The default varies by member; see the toolset's documentation. A member whose `enabled` resolves to `false` is withheld from the schema served to the model.

                            - `left_click: optional BetaBrowserLeftClickConfig or null`

                              `left_click`'s config overrides.

                              - `defer_loading: optional boolean or null`

                                Defer loading for this member. Must resolve to the same value on every enabled member of the toolset.

                              - `enabled: optional boolean or null`

                                Whether this member is offered to the model. The default varies by member; see the toolset's documentation. A member whose `enabled` resolves to `false` is withheld from the schema served to the model.

                            - `left_click_drag: optional BetaBrowserLeftClickDragConfig or null`

                              `left_click_drag`'s config overrides.

                              - `defer_loading: optional boolean or null`

                                Defer loading for this member. Must resolve to the same value on every enabled member of the toolset.

                              - `enabled: optional boolean or null`

                                Whether this member is offered to the model. The default varies by member; see the toolset's documentation. A member whose `enabled` resolves to `false` is withheld from the schema served to the model.

                            - `left_mouse_down: optional BetaBrowserLeftMouseDownConfig or null`

                              `left_mouse_down`'s config overrides.

                              - `defer_loading: optional boolean or null`

                                Defer loading for this member. Must resolve to the same value on every enabled member of the toolset.

                              - `enabled: optional boolean or null`

                                Whether this member is offered to the model. The default varies by member; see the toolset's documentation. A member whose `enabled` resolves to `false` is withheld from the schema served to the model.

                            - `left_mouse_up: optional BetaBrowserLeftMouseUpConfig or null`

                              `left_mouse_up`'s config overrides.

                              - `defer_loading: optional boolean or null`

                                Defer loading for this member. Must resolve to the same value on every enabled member of the toolset.

                              - `enabled: optional boolean or null`

                                Whether this member is offered to the model. The default varies by member; see the toolset's documentation. A member whose `enabled` resolves to `false` is withheld from the schema served to the model.

                            - `list_tabs: optional BetaBrowserListTabsConfig or null`

                              `list_tabs`'s config overrides.

                              - `defer_loading: optional boolean or null`

                                Defer loading for this member. Must resolve to the same value on every enabled member of the toolset.

                              - `enabled: optional boolean or null`

                                Whether this member is offered to the model. The default varies by member; see the toolset's documentation. A member whose `enabled` resolves to `false` is withheld from the schema served to the model.

                            - `middle_click: optional BetaBrowserMiddleClickConfig or null`

                              `middle_click`'s config overrides.

                              - `defer_loading: optional boolean or null`

                                Defer loading for this member. Must resolve to the same value on every enabled member of the toolset.

                              - `enabled: optional boolean or null`

                                Whether this member is offered to the model. The default varies by member; see the toolset's documentation. A member whose `enabled` resolves to `false` is withheld from the schema served to the model.

                            - `mouse_move: optional BetaBrowserMouseMoveConfig or null`

                              `mouse_move`'s config overrides.

                              - `defer_loading: optional boolean or null`

                                Defer loading for this member. Must resolve to the same value on every enabled member of the toolset.

                              - `enabled: optional boolean or null`

                                Whether this member is offered to the model. The default varies by member; see the toolset's documentation. A member whose `enabled` resolves to `false` is withheld from the schema served to the model.

                            - `navigate: optional BetaBrowserNavigateConfig or null`

                              `navigate`'s config overrides.

                              - `defer_loading: optional boolean or null`

                                Defer loading for this member. Must resolve to the same value on every enabled member of the toolset.

                              - `enabled: optional boolean or null`

                                Whether this member is offered to the model. The default varies by member; see the toolset's documentation. A member whose `enabled` resolves to `false` is withheld from the schema served to the model.

                            - `new_tab: optional BetaBrowserNewTabConfig or null`

                              `new_tab`'s config overrides.

                              - `defer_loading: optional boolean or null`

                                Defer loading for this member. Must resolve to the same value on every enabled member of the toolset.

                              - `enabled: optional boolean or null`

                                Whether this member is offered to the model. The default varies by member; see the toolset's documentation. A member whose `enabled` resolves to `false` is withheld from the schema served to the model.

                            - `read_console: optional BetaBrowserReadConsoleConfig or null`

                              `read_console`'s config overrides.

                              - `defer_loading: optional boolean or null`

                                Defer loading for this member. Must resolve to the same value on every enabled member of the toolset.

                              - `enabled: optional boolean or null`

                                Whether this member is offered to the model. The default varies by member; see the toolset's documentation. A member whose `enabled` resolves to `false` is withheld from the schema served to the model.

                            - `read_network: optional BetaBrowserReadNetworkConfig or null`

                              `read_network`'s config overrides.

                              - `defer_loading: optional boolean or null`

                                Defer loading for this member. Must resolve to the same value on every enabled member of the toolset.

                              - `enabled: optional boolean or null`

                                Whether this member is offered to the model. The default varies by member; see the toolset's documentation. A member whose `enabled` resolves to `false` is withheld from the schema served to the model.

                            - `read_page: optional BetaBrowserReadPageConfig or null`

                              `read_page`'s config overrides.

                              - `defer_loading: optional boolean or null`

                                Defer loading for this member. Must resolve to the same value on every enabled member of the toolset.

                              - `enabled: optional boolean or null`

                                Whether this member is offered to the model. The default varies by member; see the toolset's documentation. A member whose `enabled` resolves to `false` is withheld from the schema served to the model.

                            - `right_click: optional BetaBrowserRightClickConfig or null`

                              `right_click`'s config overrides.

                              - `defer_loading: optional boolean or null`

                                Defer loading for this member. Must resolve to the same value on every enabled member of the toolset.

                              - `enabled: optional boolean or null`

                                Whether this member is offered to the model. The default varies by member; see the toolset's documentation. A member whose `enabled` resolves to `false` is withheld from the schema served to the model.

                            - `screenshot: optional BetaBrowserScreenshotConfig or null`

                              `screenshot`'s config overrides.

                              - `defer_loading: optional boolean or null`

                                Defer loading for this member. Must resolve to the same value on every enabled member of the toolset.

                              - `enabled: optional boolean or null`

                                Whether this member is offered to the model. The default varies by member; see the toolset's documentation. A member whose `enabled` resolves to `false` is withheld from the schema served to the model.

                            - `scroll: optional BetaBrowserScrollConfig or null`

                              `scroll`'s config overrides.

                              - `defer_loading: optional boolean or null`

                                Defer loading for this member. Must resolve to the same value on every enabled member of the toolset.

                              - `enabled: optional boolean or null`

                                Whether this member is offered to the model. The default varies by member; see the toolset's documentation. A member whose `enabled` resolves to `false` is withheld from the schema served to the model.

                            - `scroll_to: optional BetaBrowserScrollToConfig or null`

                              `scroll_to`'s config overrides.

                              - `defer_loading: optional boolean or null`

                                Defer loading for this member. Must resolve to the same value on every enabled member of the toolset.

                              - `enabled: optional boolean or null`

                                Whether this member is offered to the model. The default varies by member; see the toolset's documentation. A member whose `enabled` resolves to `false` is withheld from the schema served to the model.

                            - `switch_tab: optional BetaBrowserSwitchTabConfig or null`

                              `switch_tab`'s config overrides.

                              - `defer_loading: optional boolean or null`

                                Defer loading for this member. Must resolve to the same value on every enabled member of the toolset.

                              - `enabled: optional boolean or null`

                                Whether this member is offered to the model. The default varies by member; see the toolset's documentation. A member whose `enabled` resolves to `false` is withheld from the schema served to the model.

                            - `triple_click: optional BetaBrowserTripleClickConfig or null`

                              `triple_click`'s config overrides.

                              - `defer_loading: optional boolean or null`

                                Defer loading for this member. Must resolve to the same value on every enabled member of the toolset.

                              - `enabled: optional boolean or null`

                                Whether this member is offered to the model. The default varies by member; see the toolset's documentation. A member whose `enabled` resolves to `false` is withheld from the schema served to the model.

                            - `wait: optional BetaBrowserWaitConfig or null`

                              `wait`'s config overrides.

                              - `defer_loading: optional boolean or null`

                                Defer loading for this member. Must resolve to the same value on every enabled member of the toolset.

                              - `enabled: optional boolean or null`

                                Whether this member is offered to the model. The default varies by member; see the toolset's documentation. A member whose `enabled` resolves to `false` is withheld from the schema served to the model.

                            - `zoom: optional BetaBrowserZoomConfig or null`

                              `zoom`'s config overrides.

                              - `defer_loading: optional boolean or null`

                                Defer loading for this member. Must resolve to the same value on every enabled member of the toolset.

                              - `enabled: optional boolean or null`

                                Whether this member is offered to the model. The default varies by member; see the toolset's documentation. A member whose `enabled` resolves to `false` is withheld from the schema served to the model.
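
                            The rule that `defer_loading` must resolve to the same value on every enabled member can be checked before a batch is submitted. The following is a minimal client-side sketch, not part of the API. `deferLoadingIsConsistent` is a hypothetical name, and the member defaults it takes are in the toolset's documentation.

                            ```typescript
                            // One member's overrides, mirroring the two fields listed for each member.
                            type MemberConfig = { enabled?: boolean; defer_loading?: boolean };
                            type MemberDefaults = { enabled: boolean; defer_loading: boolean };

                            // Hypothetical helper: returns true when all enabled members agree on defer_loading.
                            function deferLoadingIsConsistent(
                              defaults: Record<string, MemberDefaults>,
                              overrides: Record<string, MemberConfig | undefined>,
                            ): boolean {
                              const resolved: boolean[] = [];
                              for (const member of Object.keys(defaults)) {
                                const override = overrides[member];
                                // Absent values fall back to the member's default.
                                const enabled = override?.enabled ?? defaults[member].enabled;
                                if (!enabled) continue; // Disabled members are exempt from the rule.
                                resolved.push(override?.defer_loading ?? defaults[member].defer_loading);
                              }
                              return resolved.every((value) => value === resolved[0]);
                            }
                            ```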

                        - `BetaToolComputerUse20241022 object`

                          - `type: "computer_20241022"`

                          - `display_height_px: number`

                            The height of the display in pixels.

                            minimum: 1

                          - `display_width_px: number`

                            The width of the display in pixels.

                            minimum: 1

                          - `name: "computer"`

                            Name of the tool.

                            This is the name the model uses to call the tool, and the name that appears in `tool_use` blocks.

                          - `allowed_callers: optional array of "direct" or "code_execution_20250825" or "code_execution_20260120" or "code_execution_20260521"`

                            - `"direct"`

                            - `"code_execution_20250825"`

                            - `"code_execution_20260120"`

                            - `"code_execution_20260521"`

                          - `cache_control: optional BetaCacheControlEphemeral or null`

                            Create a cache control breakpoint at this content block.

                          - `defer_loading: optional boolean`

                            If `true`, the tool is not included in the initial system prompt. It is loaded only when tool search returns it via a `tool_reference`.

                          - `display_number: optional number or null`

                            The X11 display number (e.g. 0, 1) for the display.

                            minimum: 0

                          - `input_examples: optional array of map[unknown]`

                          - `strict: optional boolean`

                            When `true`, guarantees schema validation on tool names and inputs.
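
                          A definition for this tool combines the fixed `type` and `name` with the display fields and their minimums. This is a minimal sketch: `makeComputerTool` is a hypothetical helper, and the 1024x768 resolution and display number are illustrative values only.

                          ```typescript
                          type ComputerTool = {
                            type: "computer_20241022";
                            name: "computer";
                            display_width_px: number;
                            display_height_px: number;
                            display_number?: number;
                          };

                          // Hypothetical helper that enforces the documented minimums client-side.
                          function makeComputerTool(
                            widthPx: number,
                            heightPx: number,
                            displayNumber?: number,
                          ): ComputerTool {
                            if (widthPx < 1 || heightPx < 1) {
                              throw new RangeError("display dimensions must be at least 1 pixel");
                            }
                            const tool: ComputerTool = {
                              type: "computer_20241022",
                              name: "computer",
                              display_width_px: widthPx,
                              display_height_px: heightPx,
                            };
                            // display_number is optional, so it is set only when provided.
                            if (displayNumber !== undefined) {
                              if (displayNumber < 0) throw new RangeError("display_number must be at least 0");
                              tool.display_number = displayNumber;
                            }
                            return tool;
                          }

                          // Illustrative values: a 1024x768 screen on X11 display 1.
                          const computerTool = makeComputerTool(1024, 768, 1);
                          ```

                          `BetaToolComputerUse20250124` lists the same fields, so the same shape should carry over with `type` set to `"computer_20250124"`.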

                        - `BetaMemoryTool20250818 object`

                          - `type: "memory_20250818"`

                          - `name: "memory"`

                            Name of the tool.

                            This is the name the model uses to call the tool, and the name that appears in `tool_use` blocks.

                          - `allowed_callers: optional array of "direct" or "code_execution_20250825" or "code_execution_20260120" or "code_execution_20260521"`

                            - `"direct"`

                            - `"code_execution_20250825"`

                            - `"code_execution_20260120"`

                            - `"code_execution_20260521"`

                          - `cache_control: optional BetaCacheControlEphemeral or null`

                            Create a cache control breakpoint at this content block.

                          - `defer_loading: optional boolean`

                            If `true`, the tool is not included in the initial system prompt. It is loaded only when tool search returns it via a `tool_reference`.

                          - `input_examples: optional array of map[unknown]`

                          - `strict: optional boolean`

                            When `true`, guarantees schema validation on tool names and inputs.
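
                          Only `type` and `name` are required; the remaining fields are optional. As a rough sketch, the entry below adds two of them. The variable names are hypothetical, the choice of `"direct"` is illustrative, and the `{ type: "ephemeral" }` shape is assumed from `BetaCacheControlEphemeral`.

                          ```typescript
                          // Smallest valid definition: just the two required literal fields.
                          const minimalMemoryTool = { type: "memory_20250818", name: "memory" };

                          const cachedMemoryTool = {
                            type: "memory_20250818",
                            name: "memory",
                            // Illustrative choice: list only "direct" as an allowed caller.
                            allowed_callers: ["direct"],
                            // Assumed shape of BetaCacheControlEphemeral: a cache breakpoint at this entry.
                            cache_control: { type: "ephemeral" },
                          };

                          // The definition is sent as plain JSON in the request body.
                          const memoryToolJson = JSON.stringify(cachedMemoryTool);
                          ```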

                        - `BetaToolComputerUse20250124 object`

                          - `type: "computer_20250124"`

                          - `display_height_px: number`

                            The height of the display in pixels.

                            minimum: 1

                          - `display_width_px: number`

                            The width of the display in pixels.

                            minimum: 1

                          - `name: "computer"`

                            Name of the tool.

                            This is the name the model uses to call the tool, and the name that appears in `tool_use` blocks.

                          - `allowed_callers: optional array of "direct" or "code_execution_20250825" or "code_execution_20260120" or "code_execution_20260521"`

                            - `"direct"`

                            - `"code_execution_20250825"`

                            - `"code_execution_20260120"`

                            - `"code_execution_20260521"`

                          - `cache_control: optional BetaCacheControlEphemeral or null`

                            Create a cache control breakpoint at this content block.

                          - `defer_loading: optional boolean`

                            If `true`, the tool is not included in the initial system prompt. It is loaded only when tool search returns it via a `tool_reference`.

                          - `display_number: optional number or null`

                            The X11 display number (e.g. 0, 1) for the display.

                            minimum: 0

                          - `input_examples: optional array of map[unknown]`

                          - `strict: optional boolean`

                            When `true`, guarantees schema validation on tool names and inputs.

                        - `BetaToolTextEditor20241022 object`

                          - `type: "text_editor_20241022"`

                          - `name: "str_replace_editor"`

                            Name of the tool.

                            This is the name the model uses to call the tool, and the name that appears in `tool_use` blocks.

                          - `allowed_callers: optional array of "direct" or "code_execution_20250825" or "code_execution_20260120" or "code_execution_20260521"`

                            - `"direct"`

                            - `"code_execution_20250825"`

                            - `"code_execution_20260120"`

                            - `"code_execution_20260521"`

                          - `cache_control: optional BetaCacheControlEphemeral or null`

                            Create a cache control breakpoint at this content block.

                          - `defer_loading: optional boolean`

                            If `true`, the tool is not included in the initial system prompt. It is loaded only when tool search returns it via a `tool_reference`.

                          - `input_examples: optional array of map[unknown]`

                          - `strict: optional boolean`

                            When `true`, guarantees schema validation on tool names and inputs.
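
                          For this tool, `type` (`"text_editor_20241022"`) and `name` (`"str_replace_editor"`) differ, and `tool_use` blocks carry the `name`. A minimal sketch of matching a block back to its definition follows; `findDefinition`, the block `id`, and the empty `input` are hypothetical placeholders.

                          ```typescript
                          type ToolDefinition = { type: string; name: string };
                          type ToolUseBlock = { type: "tool_use"; id: string; name: string; input: unknown };

                          const definitions: ToolDefinition[] = [
                            { type: "text_editor_20241022", name: "str_replace_editor" },
                            { type: "memory_20250818", name: "memory" },
                          ];

                          // Hypothetical helper: match on name, since tool_use blocks carry the tool's name.
                          function findDefinition(
                            tools: ToolDefinition[],
                            block: ToolUseBlock,
                          ): ToolDefinition | undefined {
                            for (const tool of tools) {
                              if (tool.name === block.name) return tool;
                            }
                            return undefined;
                          }

                          // Placeholder block: the id and input are not real API output.
                          const block: ToolUseBlock = {
                            type: "tool_use",
                            id: "example_id",
                            name: "str_replace_editor",
                            input: {},
                          };
                          const matched = findDefinition(definitions, block);
                          ```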

                        - `BetaToolComputerUse20251124 object`

                          - `type: "computer_20251124"`

                          - `display_height_px: number`

                            The height of the display in pixels.

                            minimum: 1

                          - `display_width_px: number`

                            The width of the display in pixels.

                            minimum: 1

                          - `name: "computer"`

                            Name of the tool.

                            This is the name the model uses to call the tool, and the name that appears in `tool_use` blocks.

                          - `allowed_callers: optional array of "direct" or "code_execution_20250825" or "code_execution_20260120" or "code_execution_20260521"`

                            - `"direct"`

                            - `"code_execution_20250825"`

                            - `"code_execution_20260120"`

                            - `"code_execution_20260521"`

                          - `cache_control: optional BetaCacheControlEphemeral or null`

                            Create a cache control breakpoint at this content block.

                          - `defer_loading: optional boolean`

                            If `true`, the tool is not included in the initial system prompt. It is loaded only when tool search returns it via a `tool_reference`.

                          - `display_number: optional number or null`

                            The X11 display number (e.g. 0, 1) for the display.

                            minimum: 0

                          - `enable_zoom: optional boolean`

                            Whether to enable an action to take a zoomed-in screenshot of the screen.

                          - `input_examples: optional array of map[unknown]`

                          - `strict: optional boolean`

                            When `true`, guarantees schema validation on tool names and inputs.
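
                          Compared with the earlier computer tool versions, this one adds `enable_zoom`. A minimal sketch of a definition that turns it on, assuming an illustrative 1280x800 display (the variable names are hypothetical):

                          ```typescript
                          const zoomableComputerTool = {
                            type: "computer_20251124",
                            name: "computer",
                            // Illustrative resolution; use the dimensions of the actual display.
                            display_width_px: 1280,
                            display_height_px: 800,
                            // Enables the action that takes a zoomed-in screenshot.
                            enable_zoom: true,
                          };

                          const zoomableToolJson = JSON.stringify(zoomableComputerTool);
                          ```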

                        - `BetaComputerToolset20260801 object`

                          The computer toolset: a single `tools[]` entry, with no `name`,
                          that declares the computer tool family. The model is served the
                          family's tool, and any members disabled via `configs` are removed
                          from its schema. Every member, including zoom, is enabled by
                          default. The single-tool options `display_number` and
                          `enable_zoom` are not fields of a toolset entry, which carries only
                          `type`, `configs`, and `cache_control`. Zoom is controlled
                          via `configs.zoom.enabled`.
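
                          A minimal sketch of a toolset entry that disables zoom and leaves every other member at its default. `isMemberEnabled` is a hypothetical client-side helper.

                          ```typescript
                          type MemberConfig = { enabled?: boolean; defer_loading?: boolean };
                          type ComputerToolset = {
                            type: "computer_toolset_20260801";
                            configs?: Record<string, MemberConfig> | null;
                          };

                          // No name, display_number, or enable_zoom: zoom is set through configs.
                          const computerToolset: ComputerToolset = {
                            type: "computer_toolset_20260801",
                            configs: { zoom: { enabled: false } },
                          };

                          // Hypothetical helper. Every member defaults to enabled, so anything
                          // absent resolves to true.
                          function isMemberEnabled(entry: ComputerToolset, member: string): boolean {
                            return entry.configs?.[member]?.enabled ?? true;
                          }
                          ```

                          With this entry, `isMemberEnabled(computerToolset, "zoom")` is `false`, while `isMemberEnabled(computerToolset, "screenshot")` is `true`.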

                          - `type: "computer_toolset_20260801"`

                          - `cache_control: optional BetaCacheControlEphemeral or null`

                            Create a cache control breakpoint at this content block.

                          - `configs: optional BetaComputerToolsetConfigs or null`

                            Sparse per-member overrides, keyed by member name. Omitting the field, passing `null`, and passing `{}` are equivalent; a member's defaults apply wherever its key is absent.

                            - `type: optional BetaComputerTypeConfig or null`

                              `type`'s config overrides.

                              - `defer_loading: optional boolean or null`

                                Defer loading for this member. Must resolve to the same value on every enabled member of the toolset.

                              - `enabled: optional boolean or null`

                                Whether this member is offered to the model. Default is per member, per the toolset's documentation. A member whose enabled resolves false is withheld from the served schema.

                            - `cursor_position: optional BetaComputerCursorPositionConfig or null`

                              `cursor_position`'s config overrides.

                              - `defer_loading: optional boolean or null`

                                Defer loading for this member. Must resolve to the same value on every enabled member of the toolset.

                              - `enabled: optional boolean or null`

                                Whether this member is offered to the model. Default is per member, per the toolset's documentation. A member whose enabled resolves false is withheld from the served schema.

                            - `double_click: optional BetaComputerDoubleClickConfig or null`

                              `double_click`'s config overrides.

                              - `defer_loading: optional boolean or null`

                                Defer loading for this member. Must resolve to the same value on every enabled member of the toolset.

                              - `enabled: optional boolean or null`

                                Whether this member is offered to the model. Default is per member, per the toolset's documentation. A member whose enabled resolves false is withheld from the served schema.

                            - `hold_key: optional BetaComputerHoldKeyConfig or null`

                              `hold_key`'s config overrides.

                              - `defer_loading: optional boolean or null`

                                Defer loading for this member. Must resolve to the same value on every enabled member of the toolset.

                              - `enabled: optional boolean or null`

                                Whether this member is offered to the model. Default is per member, per the toolset's documentation. A member whose enabled resolves false is withheld from the served schema.

                            - `key: optional BetaComputerKeyConfig or null`

                              `key`'s config overrides.

                              - `defer_loading: optional boolean or null`

                                Defer loading for this member. Must resolve to the same value on every enabled member of the toolset.

                              - `enabled: optional boolean or null`

                                Whether this member is offered to the model. Default is per member, per the toolset's documentation. A member whose enabled resolves false is withheld from the served schema.

                            - `left_click: optional BetaComputerLeftClickConfig or null`

                              `left_click`'s config overrides.

                              - `defer_loading: optional boolean or null`

                                Defer loading for this member. Must resolve to the same value on every enabled member of the toolset.

                              - `enabled: optional boolean or null`

                                Whether this member is offered to the model. Default is per member, per the toolset's documentation. A member whose enabled resolves false is withheld from the served schema.

                            - `left_click_drag: optional BetaComputerLeftClickDragConfig or null`

                              `left_click_drag`'s config overrides.

                              - `defer_loading: optional boolean or null`

                                Defer loading for this member. Must resolve to the same value on every enabled member of the toolset.

                              - `enabled: optional boolean or null`

                                Whether this member is offered to the model. Default is per member, per the toolset's documentation. A member whose enabled resolves false is withheld from the served schema.

                            - `left_mouse_down: optional BetaComputerLeftMouseDownConfig or null`

                              `left_mouse_down`'s config overrides.

                              - `defer_loading: optional boolean or null`

                                Defer loading for this member. Must resolve to the same value on every enabled member of the toolset.

                              - `enabled: optional boolean or null`

                                Whether this member is offered to the model. Default is per member, per the toolset's documentation. A member whose enabled resolves false is withheld from the served schema.

                            - `left_mouse_up: optional BetaComputerLeftMouseUpConfig or null`

                              `left_mouse_up`'s config overrides.

                              - `defer_loading: optional boolean or null`

                                Defer loading for this member. Must resolve to the same value on every enabled member of the toolset.

                              - `enabled: optional boolean or null`

                                Whether this member is offered to the model. Default is per member, per the toolset's documentation. A member whose enabled resolves false is withheld from the served schema.

                            - `middle_click: optional BetaComputerMiddleClickConfig or null`

                              `middle_click`'s config overrides.

                              - `defer_loading: optional boolean or null`

                                Defer loading for this member. Must resolve to the same value on every enabled member of the toolset.

                              - `enabled: optional boolean or null`

                                Whether this member is offered to the model. Default is per member, per the toolset's documentation. A member whose enabled resolves false is withheld from the served schema.

                            - `mouse_move: optional BetaComputerMouseMoveConfig or null`

                              `mouse_move`'s config overrides.

                              - `defer_loading: optional boolean or null`

                                Defer loading for this member. Must resolve to the same value on every enabled member of the toolset.

                              - `enabled: optional boolean or null`

                                Whether this member is offered to the model. Default is per member, per the toolset's documentation. A member whose enabled resolves false is withheld from the served schema.

                            - `right_click: optional BetaComputerRightClickConfig or null`

                              `right_click`'s config overrides.

                              - `defer_loading: optional boolean or null`

                                Defer loading for this member. Must resolve to the same value on every enabled member of the toolset.

                              - `enabled: optional boolean or null`

                                Whether this member is offered to the model. Default is per member, per the toolset's documentation. A member whose enabled resolves false is withheld from the served schema.

                            - `screenshot: optional BetaComputerScreenshotConfig or null`

                              `screenshot`'s config overrides.

                              - `defer_loading: optional boolean or null`

                                Defer loading for this member. Must resolve to the same value on every enabled member of the toolset.

                              - `enabled: optional boolean or null`

                                Whether this member is offered to the model. Default is per member, per the toolset's documentation. A member whose enabled resolves false is withheld from the served schema.

                            - `scroll: optional BetaComputerScrollConfig or null`

                              `scroll`'s config overrides.

                              - `defer_loading: optional boolean or null`

                                Defer loading for this member. Must resolve to the same value on every enabled member of the toolset.

                              - `enabled: optional boolean or null`

                                Whether this member is offered to the model. Default is per member, per the toolset's documentation. A member whose enabled resolves false is withheld from the served schema.

                            - `triple_click: optional BetaComputerTripleClickConfig or null`

                              `triple_click`'s config overrides.

                              - `defer_loading: optional boolean or null`

                                Defer loading for this member. Must resolve to the same value on every enabled member of the toolset.

                              - `enabled: optional boolean or null`

                                Whether this member is offered to the model. Default is per member, per the toolset's documentation. A member whose enabled resolves false is withheld from the served schema.

                            - `wait: optional BetaComputerWaitConfig or null`

                              `wait`'s config overrides.

                              - `defer_loading: optional boolean or null`

                                Defer loading for this member. Must resolve to the same value on every enabled member of the toolset.

                              - `enabled: optional boolean or null`

                                Whether this member is offered to the model. Default is per member, per the toolset's documentation. A member whose enabled resolves false is withheld from the served schema.

                            - `zoom: optional BetaComputerZoomConfig or null`

                              `zoom`'s config overrides.

                              - `defer_loading: optional boolean or null`

                                Defer loading for this member. Must resolve to the same value on every enabled member of the toolset.

                              - `enabled: optional boolean or null`

                                Whether this member is offered to the model. Default is per member, per the toolset's documentation. A member whose enabled resolves false is withheld from the served schema.

                        - `BetaToolTextEditor20250124 object`

                          - `type: "text_editor_20250124"`

                          - `name: "str_replace_editor"`

                            Name of the tool.

                            This is how the tool will be called by the model and in `tool_use` blocks.

                          - `allowed_callers: optional array of "direct" or "code_execution_20250825" or "code_execution_20260120" or "code_execution_20260521"`

                            - `"direct"`

                            - `"code_execution_20250825"`

                            - `"code_execution_20260120"`

                            - `"code_execution_20260521"`

                          - `cache_control: optional BetaCacheControlEphemeral or null`

                            Create a cache control breakpoint at this content block.

                          - `defer_loading: optional boolean`

                            If true, the tool is not included in the initial system prompt. It is loaded only when tool search returns it via a `tool_reference`.

                          - `input_examples: optional array of map[unknown]`

                          - `strict: optional boolean`

                            When true, guarantees schema validation on tool names and inputs.

                        - `BetaToolTextEditor20250429 object`

                          - `type: "text_editor_20250429"`

                          - `name: "str_replace_based_edit_tool"`

                            Name of the tool.

                            This is how the tool will be called by the model and in `tool_use` blocks.

                          - `allowed_callers: optional array of "direct" or "code_execution_20250825" or "code_execution_20260120" or "code_execution_20260521"`

                            - `"direct"`

                            - `"code_execution_20250825"`

                            - `"code_execution_20260120"`

                            - `"code_execution_20260521"`

                          - `cache_control: optional BetaCacheControlEphemeral or null`

                            Create a cache control breakpoint at this content block.

                          - `defer_loading: optional boolean`

                            If true, the tool is not included in the initial system prompt. It is loaded only when tool search returns it via a `tool_reference`.

                          - `input_examples: optional array of map[unknown]`

                          - `strict: optional boolean`

                            When true, guarantees schema validation on tool names and inputs.

                        - `BetaToolTextEditor20250728 object`

                          - `type: "text_editor_20250728"`

                          - `name: "str_replace_based_edit_tool"`

                            Name of the tool.

                            This is how the tool will be called by the model and in `tool_use` blocks.

                          - `allowed_callers: optional array of "direct" or "code_execution_20250825" or "code_execution_20260120" or "code_execution_20260521"`

                            - `"direct"`

                            - `"code_execution_20250825"`

                            - `"code_execution_20260120"`

                            - `"code_execution_20260521"`

                          - `cache_control: optional BetaCacheControlEphemeral or null`

                            Create a cache control breakpoint at this content block.

                          - `defer_loading: optional boolean`

                            If true, the tool is not included in the initial system prompt. It is loaded only when tool search returns it via a `tool_reference`.

                          - `input_examples: optional array of map[unknown]`

                          - `max_characters: optional number or null`

                            Maximum number of characters to display when viewing a file. If not specified, defaults to displaying the full file.

                            minimum: 1

                          - `strict: optional boolean`

                            When true, guarantees schema validation on tool names and inputs.
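
                          The text editor versions above do not all share the same `name`, so `type` and `name` must be paired correctly. This minimal sketch builds a matching pair; the `editorTool` helper and the `10000` character limit are illustrative assumptions.

                          ```typescript
                          // Each `type` is paired with the fixed `name` from its schema.
                          const editorNameByType = {
                            text_editor_20250124: "str_replace_editor",
                            text_editor_20250429: "str_replace_based_edit_tool",
                            text_editor_20250728: "str_replace_based_edit_tool",
                          } as const;

                          type EditorType = keyof typeof editorNameByType;

                          // Hypothetical helper that returns the two required fields.
                          function editorTool(type: EditorType) {
                            return { type, name: editorNameByType[type] };
                          }

                          // Of these three versions, only 20250728 lists `max_characters`. The limit is an example value.
                          const cappedEditor = { ...editorTool("text_editor_20250728"), max_characters: 10000 };

                          console.log(JSON.stringify(cappedEditor));
                          ```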

                        - `BetaWebSearchTool20250305 object`

                          - `type: "web_search_20250305"`

                          - `name: "web_search"`

                            Name of the tool.

                            This is how the tool will be called by the model and in `tool_use` blocks.

                          - `allowed_callers: optional array of "direct" or "code_execution_20250825" or "code_execution_20260120" or "code_execution_20260521"`

                            - `"direct"`

                            - `"code_execution_20250825"`

                            - `"code_execution_20260120"`

                            - `"code_execution_20260521"`

                          - `allowed_domains: optional array of string or null`

                            If provided, only these domains will be included in results. Cannot be used alongside `blocked_domains`.

                          - `blocked_domains: optional array of string or null`

                            If provided, these domains will never appear in results. Cannot be used alongside `allowed_domains`.

                          - `cache_control: optional BetaCacheControlEphemeral or null`

                            Create a cache control breakpoint at this content block.

                          - `defer_loading: optional boolean`

                            If true, the tool is not included in the initial system prompt. It is loaded only when tool search returns it via a `tool_reference`.

                          - `max_uses: optional number or null`

                            Maximum number of times the tool can be used in the API request.

                            minimum: 1

                          - `strict: optional boolean`

                            When true, guarantees schema validation on tool names and inputs.

                          - `user_location: optional BetaUserLocation or null`

                            Parameters for the user's location. Used to provide more relevant search results.

                            - `type: "approximate"`

                            - `city: optional string or null`

                              The city of the user.

                              minLength: 1, maxLength: 255

                            - `country: optional string or null`

                              The two-letter [ISO country code](https://en.wikipedia.org/wiki/ISO_3166-1_alpha-2) of the user.

                              minLength: 2, maxLength: 2

                            - `region: optional string or null`

                              The region of the user.

                              minLength: 1, maxLength: 255

                            - `timezone: optional string or null`

                              The [IANA timezone](https://nodatime.org/TimeZones) of the user.

                              minLength: 1, maxLength: 255
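
                          A minimal sketch of a `web_search_20250305` definition that restricts results and sets an approximate location. The domain, location, and `max_uses` values are placeholders, and `hasDomainConflict` is a hypothetical client-side check for the rule that `allowed_domains` and `blocked_domains` cannot be combined.

                          ```typescript
                          // Subset of the fields listed above.
                          interface WebSearchToolDefinition {
                            type: "web_search_20250305";
                            name: "web_search";
                            allowed_domains?: string[] | null;
                            blocked_domains?: string[] | null;
                            max_uses?: number | null;
                            user_location?: {
                              type: "approximate";
                              city?: string | null;
                              country?: string | null;
                              region?: string | null;
                              timezone?: string | null;
                            } | null;
                          }

                          // All values other than `type` and `name` are placeholders.
                          const searchTool: WebSearchToolDefinition = {
                            type: "web_search_20250305",
                            name: "web_search",
                            allowed_domains: ["example.com"],
                            max_uses: 5,
                            user_location: {
                              type: "approximate",
                              city: "Berlin",
                              country: "DE", // two-letter ISO code
                              timezone: "Europe/Berlin", // IANA timezone
                            },
                          };

                          // Hypothetical check: true when both domain lists are set.
                          function hasDomainConflict(tool: WebSearchToolDefinition): boolean {
                            return tool.allowed_domains != null && tool.blocked_domains != null;
                          }

                          console.log(hasDomainConflict(searchTool)); // false
                          ```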

                        - `BetaWebFetchTool20250910 object`

                          - `type: "web_fetch_20250910"`

                          - `name: "web_fetch"`

                            Name of the tool.

                            This is how the tool will be called by the model and in `tool_use` blocks.

                          - `allowed_callers: optional array of "direct" or "code_execution_20250825" or "code_execution_20260120" or "code_execution_20260521"`

                            - `"direct"`

                            - `"code_execution_20250825"`

                            - `"code_execution_20260120"`

                            - `"code_execution_20260521"`

                          - `allowed_domains: optional array of string or null`

                            List of domains the tool is allowed to fetch from.

                          - `blocked_domains: optional array of string or null`

                            List of domains the tool is blocked from fetching from.

                          - `cache_control: optional BetaCacheControlEphemeral or null`

                            Create a cache control breakpoint at this content block.

                          - `citations: optional BetaCitationsConfigParam or null`

                            Citations configuration for fetched documents. Citations are disabled by default.

                          - `defer_loading: optional boolean`

                            If true, the tool is not included in the initial system prompt. It is loaded only when tool search returns it via a `tool_reference`.

                          - `max_content_tokens: optional number or null`

                            Maximum number of tokens of web page text content to include in the context. The limit is approximate and does not apply to binary content such as PDFs.

                            minimum: 1

                          - `max_uses: optional number or null`

                            Maximum number of times the tool can be used in the API request.

                            minimum: 1

                          - `strict: optional boolean`

                            When true, guarantees schema validation on tool names and inputs.

                          - `url_sources: optional BetaWebFetchURLSources or null`

                            Which sources contribute to the set of URLs the tool may fetch. If omitted, every source contributes.

                            - `client_tool_results: optional BetaWebFetchURLSourceAll or BetaWebFetchURLSourceNone or BetaWebFetchURLSourceOnly or BetaWebFetchURLSourceExcept`

                              Which client tools' results contribute fetchable URLs: `"all"`, `"none"`, or an `"only"` or `"except"` list of client tool names from `tools[]`.

                              - `BetaWebFetchURLSourceAll object`

                                The `url_sources` variant under which a source contributes in
                                full: every result of the tool filter's source, or all user input.

                                - `type: "all"`

                              - `BetaWebFetchURLSourceNone object`

                                The `url_sources` variant under which a source contributes nothing:
                                no result of the tool filter's source, or no user input.

                                - `type: "none"`

                              - `BetaWebFetchURLSourceOnly object`

                                The tool filter variant under which only the named tools' results
                                contribute.

                                - `type: "only"`

                                - `tools: array of BetaWebFetchURLSourceToolReference`

                                  - `type: "tool_reference"`

                                  - `name: string`

                              - `BetaWebFetchURLSourceExcept object`

                                The tool filter variant under which every result contributes
                                except those of the named tools.

                                - `type: "except"`

                                - `tools: array of BetaWebFetchURLSourceToolReference`

                                  - `type: "tool_reference"`

                                  - `name: string`

                            - `server_tool_results: optional BetaWebFetchURLSourceAll or BetaWebFetchURLSourceNone or BetaWebFetchURLSourceOnly or BetaWebFetchURLSourceExcept`

                              Which server tools' results contribute fetchable URLs: `"all"`, `"none"`, or an `"only"` or `"except"` list of server tool names from `tools[]`. Only `web_search` and `web_fetch` results ever contribute.

                              - `BetaWebFetchURLSourceAll object`

                                The `url_sources` variant under which a source contributes in
                                full: every result of the tool filter's source, or all user input.

                              - `BetaWebFetchURLSourceNone object`

                                The `url_sources` variant under which a source contributes nothing:
                                no result of the tool filter's source, or no user input.

                              - `BetaWebFetchURLSourceOnly object`

                                The tool filter variant under which only the named tools' results
                                contribute.

                              - `BetaWebFetchURLSourceExcept object`

                                The tool filter variant under which every result contributes
                                except those of the named tools.

                            - `user_input: optional BetaWebFetchURLSourceAll or BetaWebFetchURLSourceNone`

                              Whether URLs in user messages are fetchable: `"all"` or `"none"`.

                              - `BetaWebFetchURLSourceAll object`

                                The `url_sources` variant under which a source contributes in
                                full: every result of the tool filter's source, or all user input.

                              - `BetaWebFetchURLSourceNone object`

                                The `url_sources` variant under which a source contributes nothing:
                                no result of the tool filter's source, or no user input.
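
                          The `url_sources` variants can be read as a filter over tool names. This is a minimal sketch of that reading, not the server's implementation: the `contributes` helper and the client tool names `lookup_docs` and `read_inbox` are hypothetical, and treating an omitted filter as `"all"` is an assumption.

                          ```typescript
                          type ToolReference = { type: "tool_reference"; name: string };

                          // The four variants listed above.
                          type SourceFilter =
                            | { type: "all" }
                            | { type: "none" }
                            | { type: "only"; tools: ToolReference[] }
                            | { type: "except"; tools: ToolReference[] };

                          // Hypothetical helper: does this tool's result contribute fetchable URLs?
                          function contributes(filter: SourceFilter | undefined, toolName: string): boolean {
                            if (filter === undefined) return true; // assumption: omitted behaves like "all"
                            switch (filter.type) {
                              case "all":
                                return true;
                              case "none":
                                return false;
                              case "only":
                                return filter.tools.some((t) => t.name === toolName);
                              case "except":
                                return !filter.tools.some((t) => t.name === toolName);
                            }
                          }

                          // `lookup_docs` is a hypothetical client tool name from tools[].
                          const urlSources: Record<string, SourceFilter> = {
                            client_tool_results: { type: "only", tools: [{ type: "tool_reference", name: "lookup_docs" }] },
                            server_tool_results: { type: "all" },
                            user_input: { type: "none" },
                          };

                          const fetchTool = { type: "web_fetch_20250910", name: "web_fetch", url_sources: urlSources };

                          console.log(contributes(fetchTool.url_sources.client_tool_results, "lookup_docs")); // true
                          console.log(contributes(fetchTool.url_sources.client_tool_results, "read_inbox")); // false
                          ```

                          With this configuration, URLs in user messages are not fetchable, and `lookup_docs` is the only client tool whose results add fetchable URLs.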

                        - `BetaWebSearchTool20260209 object`

                          - `type: "web_search_20260209"`

                          - `name: "web_search"`

                            Name of the tool.

                            This is how the tool will be called by the model and in `tool_use` blocks.

                          - `allowed_callers: optional array of "direct" or "code_execution_20250825" or "code_execution_20260120" or "code_execution_20260521"`

                            - `"direct"`

                            - `"code_execution_20250825"`

                            - `"code_execution_20260120"`

                            - `"code_execution_20260521"`

                          - `allowed_domains: optional array of string or null`

                            If provided, only these domains will be included in results. Cannot be used alongside `blocked_domains`.

                          - `blocked_domains: optional array of string or null`

                            If provided, these domains will never appear in results. Cannot be used alongside `allowed_domains`.

                          - `cache_control: optional BetaCacheControlEphemeral or null`

                            Create a cache control breakpoint at this content block.

                          - `defer_loading: optional boolean`

                            If true, the tool is not included in the initial system prompt. It is loaded only when tool search returns it via a `tool_reference`.

                          - `max_uses: optional number or null`

                            Maximum number of times the tool can be used in the API request.

                            minimum: 1

                          - `strict: optional boolean`

                            When true, guarantees schema validation on tool names and inputs.

                          - `user_location: optional BetaUserLocation or null`

                            Parameters for the user's location. Used to provide more relevant search results.

                        - `BetaWebFetchTool20260209 object`

                          - `type: "web_fetch_20260209"`

                          - `name: "web_fetch"`

                            Name of the tool.

                            This is how the tool will be called by the model and in `tool_use` blocks.

                          - `allowed_callers: optional array of "direct" or "code_execution_20250825" or "code_execution_20260120" or "code_execution_20260521"`

                            - `"direct"`

                            - `"code_execution_20250825"`

                            - `"code_execution_20260120"`

                            - `"code_execution_20260521"`

                          - `allowed_domains: optional array of string or null`

                            List of domains the tool is allowed to fetch from.

                          - `blocked_domains: optional array of string or null`

                            List of domains the tool is blocked from fetching from.

                          - `cache_control: optional BetaCacheControlEphemeral or null`

                            Create a cache control breakpoint at this content block.

                          - `citations: optional BetaCitationsConfigParam or null`

                            Citations configuration for fetched documents. Citations are disabled by default.

                          - `defer_loading: optional boolean`

                            If true, the tool is not included in the initial system prompt. It is loaded only when tool search returns it via a `tool_reference`.

                          - `max_content_tokens: optional number or null`

                            Maximum number of tokens of web page text content to include in the context. The limit is approximate and does not apply to binary content such as PDFs.

                            minimum: 1

                          - `max_uses: optional number or null`

                            Maximum number of times the tool can be used in the API request.

                            minimum: 1

                          - `strict: optional boolean`

                            When true, guarantees schema validation on tool names and inputs.

                          - `url_sources: optional BetaWebFetchURLSources or null`

                            Which sources contribute to the set of URLs the tool may fetch. If omitted, every source contributes.

                        - `BetaWebFetchTool20260309 object`

                          Web fetch tool with a `use_cache` parameter for bypassing cached content.

                          - `type: "web_fetch_20260309"`

                          - `name: "web_fetch"`

                            Name of the tool.

                            This is how the tool will be called by the model and in `tool_use` blocks.

                          - `allowed_callers: optional array of "direct" or "code_execution_20250825" or "code_execution_20260120" or "code_execution_20260521"`

                            - `"direct"`

                            - `"code_execution_20250825"`

                            - `"code_execution_20260120"`

                            - `"code_execution_20260521"`

                          - `allowed_domains: optional array of string or null`

                            List of domains the tool is allowed to fetch from.

                          - `blocked_domains: optional array of string or null`

                            List of domains the tool is blocked from fetching from.

                          - `cache_control: optional BetaCacheControlEphemeral or null`

                            Create a cache control breakpoint at this content block.

                          - `citations: optional BetaCitationsConfigParam or null`

                            Citations configuration for fetched documents. Citations are disabled by default.

                          - `defer_loading: optional boolean`

                            If true, the tool is not included in the initial system prompt. It is loaded only when tool search returns it via a `tool_reference`.

                          - `max_content_tokens: optional number or null`

                            Maximum number of tokens of web page text content to include in the context. The limit is approximate and does not apply to binary content such as PDFs.

                            minimum: 1

                          - `max_uses: optional number or null`

                            Maximum number of times the tool can be used in the API request.

                            minimum: 1

                          - `strict: optional boolean`

                            When true, guarantees schema validation on tool names and inputs.

                          - `url_sources: optional BetaWebFetchURLSources or null`

                            Which sources contribute to the set of URLs the tool may fetch. If omitted, every source contributes.

                          - `use_cache: optional boolean`

                            Whether to use cached content. Set to false to bypass the cache and fetch fresh content. Do this only when the user explicitly requests fresh content or when fetching rapidly changing sources.
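
                          A minimal sketch of a `web_fetch_20260309` definition that bypasses the cache only when fresh content is needed. The `buildFetchTool` helper, its flag, and the numeric limits are illustrative assumptions.

                          ```typescript
                          // Hypothetical helper; the caller decides whether fresh content is required.
                          function buildFetchTool(needsFreshContent: boolean) {
                            return {
                              type: "web_fetch_20260309",
                              name: "web_fetch",
                              max_uses: 3, // example value
                              max_content_tokens: 20000, // example value; approximate, text content only
                              use_cache: !needsFreshContent,
                            };
                          }

                          console.log(buildFetchTool(false).use_cache); // true
                          console.log(buildFetchTool(true).use_cache); // false
                          ```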

                        - `BetaWebSearchTool20260318 object`

                          - `type: "web_search_20260318"`

                          - `name: "web_search"`

                            Name of the tool.

                            This is how the tool will be called by the model and in `tool_use` blocks.

                          - `allowed_callers: optional array of "direct" or "code_execution_20250825" or "code_execution_20260120" or "code_execution_20260521"`

                            - `"direct"`

                            - `"code_execution_20250825"`

                            - `"code_execution_20260120"`

                            - `"code_execution_20260521"`

                          - `allowed_domains: optional array of string or null`

                            If provided, only these domains will be included in results. Cannot be used alongside `blocked_domains`.

                          - `blocked_domains: optional array of string or null`

                            If provided, these domains will never appear in results. Cannot be used alongside `allowed_domains`.

                          - `cache_control: optional BetaCacheControlEphemeral or null`

                            Create a cache control breakpoint at this content block.

                          - `defer_loading: optional boolean`

                            If true, the tool is not included in the initial system prompt. It is loaded only when tool search returns it via a `tool_reference`.

                          - `max_uses: optional number or null`

                            Maximum number of times the tool can be used in the API request.

                            minimum: 1

                          - `response_inclusion: optional "full" or "excluded"`

                            How this tool's result blocks appear in the API response when the result was consumed by a completed `code_execution` call in the same turn. `"full"` returns the complete content (default). `"excluded"` drops the nested `server_tool_use` and result block pair entirely. Results from direct calls, or from `code_execution` calls that paused before completing, are always returned in full so they can be sent back on the next turn.

                            - `"full"`

                            - `"excluded"`

                          - `strict: optional boolean`

                            When true, guarantees schema validation on tool names and inputs.

                          - `user_location: optional BetaUserLocation or null`

                            Parameters for the user's location. Used to provide more relevant search results.
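
                          The `response_inclusion` rule drops results in only one case. This minimal sketch models that rule on the client; the `CallContext` labels and the `resultIsReturned` helper are hypothetical and are not API values.

                          ```typescript
                          type ResponseInclusion = "full" | "excluded";

                          // Hypothetical labels for how the tool result was produced.
                          type CallContext = "direct" | "code_execution_completed" | "code_execution_paused";

                          // Hypothetical helper. An omitted setting uses the documented default, "full".
                          function resultIsReturned(context: CallContext, setting: ResponseInclusion = "full"): boolean {
                            return !(setting === "excluded" && context === "code_execution_completed");
                          }

                          // Example definition that allows both direct and code execution callers.
                          const excludingSearchTool = {
                            type: "web_search_20260318",
                            name: "web_search",
                            allowed_callers: ["direct", "code_execution_20260120"],
                            response_inclusion: "excluded",
                          } as const;

                          const inclusion = excludingSearchTool.response_inclusion;
                          console.log(resultIsReturned("code_execution_completed", inclusion)); // false
                          console.log(resultIsReturned("code_execution_paused", inclusion)); // true
                          console.log(resultIsReturned("direct", inclusion)); // true
                          ```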

                        - `BetaWebFetchTool20260318 object`

                          - `type: "web_fetch_20260318"`

                          - `name: "web_fetch"`

                            Name of the tool.

                            This is how the tool will be called by the model and in `tool_use` blocks.

                          - `allowed_callers: optional array of "direct" or "code_execution_20250825" or "code_execution_20260120" or "code_execution_20260521"`

                            - `"direct"`

                            - `"code_execution_20250825"`

                            - `"code_execution_20260120"`

                            - `"code_execution_20260521"`

                          - `allowed_domains: optional array of string or null`

                            List of domains the tool is allowed to fetch from.

                          - `blocked_domains: optional array of string or null`

                            List of domains the tool is blocked from fetching from.

                          - `cache_control: optional BetaCacheControlEphemeral or null`

                            Create a cache control breakpoint at this content block.

                          - `citations: optional BetaCitationsConfigParam or null`

                            Citations configuration for fetched documents. Citations are disabled by default.

                          - `defer_loading: optional boolean`

                            If true, the tool is not included in the initial system prompt. It is loaded only when tool search returns it via a `tool_reference`.

                          - `max_content_tokens: optional number or null`

                            Maximum number of tokens of web page text content to include in the context. The limit is approximate and does not apply to binary content such as PDFs.

                            minimum: 1

                          - `max_uses: optional number or null`

                            Maximum number of times the tool can be used in the API request.

                            minimum: 1

                          - `response_inclusion: optional "full" or "excluded"`

                            How this tool's result blocks appear in the API response when the result was consumed by a completed `code_execution` call in the same turn. `"full"` returns the complete content (default). `"excluded"` drops the nested `server_tool_use` and result block pair entirely. Results from direct calls, or from `code_execution` calls that paused before completing, are always returned in full so they can be sent back on the next turn.

                            - `"full"`

                            - `"excluded"`

                          - `strict: optional boolean`

                            When true, guarantees schema validation on tool names and inputs.

                          - `url_sources: optional BetaWebFetchURLSources or null`

                            Which sources contribute to the set of URLs the tool may fetch. If omitted, every source contributes.

                          - `use_cache: optional boolean`

                            Whether to use cached content. Set to false to bypass the cache and fetch fresh content. Do this only when the user explicitly requests fresh content or when fetching rapidly changing sources.

                        - `BetaAdvisorTool20260301 object`

                          - `type: "advisor_20260301"`

                          - `model: Model`

                            The model that will complete your prompt.

                            See [models](https://docs.anthropic.com/en/docs/models-overview) for additional details and options.

                            - `"claude-opus-5-6"`

                              Powerful intelligence for coding, knowledge work, and long-running agents

                            - `"claude-sonnet-5-6"`

                              Efficient model for coding and agents

                            - `"claude-fable-5-2"`

                              Built for the most ambitious work in coding, enterprise workflows, and the sciences

                            - `"claude-mythos-5-2"`

                              Built for the most demanding cybersecurity and life sciences research, available through verification programs

                            - `"claude-haiku-5-5"`

                              Fastest model for high-volume, real-time tasks

                            - `"claude-sonnet-5-5"`

                              Efficient model for coding and agents

                            - `"claude-fable-5-1"`

                              Frontier intelligence for ambitious tasks across coding, scientific discovery, and enterprise workflows

                            - `"claude-opus-5-5"`

                              Powerful intelligence for coding, knowledge work, and long-running agents

                            - `"claude-mythos-5-1"`

                              Our most capable model for cybersecurity and biology research, available through trusted access programs

                            - `"claude-sonnet-5"`

                              Efficient model for coding and agents

                            - `"claude-fable-5"`

                              Next generation of intelligence for the hardest knowledge work and coding problems

                            - `"claude-mythos-5"`

                              Most capable model for cybersecurity and biology research

                            - `"claude-opus-5"`

                              Powerful intelligence for long-running agents and coding

                            - `"claude-opus-4-8"`

                              Powerful intelligence for long-running agents and coding

                            - `"claude-opus-4-7"`

                              Powerful intelligence for long-running agents and coding

                            - `"claude-opus-4-6"`

                              Powerful intelligence for long-running agents and coding

                            - `"claude-sonnet-4-6"`

                              Best combination of speed and intelligence

                            - `"claude-haiku-4-5"`

                            - `"claude-haiku-4-5-20251001"`

                            - `"claude-opus-4-5"`

                              **Deprecated**: Will reach end-of-life on January 22, 2027. Please migrate to `claude-opus-5-5`. Visit https://docs.anthropic.com/en/docs/resources/model-deprecations for more information.

                              Powerful intelligence for long-running agents and coding

                            - `"claude-opus-4-5-20251101"`

                              **Deprecated**: Will reach end-of-life on January 22, 2027. Please migrate to `claude-opus-5-5`. Visit https://docs.anthropic.com/en/docs/resources/model-deprecations for more information.

                              Powerful intelligence for long-running agents and coding

                            - `string`

                          - `name: "advisor"`

                            Name of the tool.

                            The model calls the tool by this name, and the name appears in `tool_use` blocks.

                          - `allowed_callers: optional array of "direct" or "code_execution_20250825" or "code_execution_20260120" or "code_execution_20260521"`

                            - `"direct"`

                            - `"code_execution_20250825"`

                            - `"code_execution_20260120"`

                            - `"code_execution_20260521"`

                          - `cache_control: optional BetaCacheControlEphemeral or null`

                            Create a cache control breakpoint at this content block.

                          - `caching: optional BetaCacheControlEphemeral or null`

                            Caching for the advisor's own prompt. When set, each advisor call writes a cache entry at the given TTL so subsequent calls in the same conversation read the stable prefix. When omitted, the advisor prompt is not cached.

                          - `defer_loading: optional boolean`

                            If `true`, the tool is not included in the initial system prompt. It is loaded only when tool search returns it through a `tool_reference`.

                          - `max_tokens: optional number or null`

                            Bounds the advisor's total output (thinking + text) per call. When the advisor hits this cap, the returned `advisor_result` or `advisor_redacted_result` block carries `stop_reason: "max_tokens"`, and a truncation note is appended to the advice text the worker model sees (inside the encrypted blob in redacted mode).

                            When set, the API also passes the advisor its remaining-token budget, so the advisor shapes its output toward the cap. When omitted, the advisor model's default output cap applies and the API doesn't pass a budget.

                            minimum: 1024

                          - `max_uses: optional number or null`

                            Maximum number of times the tool can be used in the API request.

                            minimum: 1

                          - `strict: optional boolean`

                            When `true`, guarantees schema validation of tool names and inputs.
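
                          A minimal sketch of an advisor tool entry that checks the two documented minimums before sending. The `advisorTool` helper is hypothetical, the `{ type: "ephemeral" }` shape for `caching` is assumed, and the model and limits are placeholder values.

                          ```typescript
                          // Subset of the BetaAdvisorTool20260301 fields.
                          interface AdvisorTool {
                            type: "advisor_20260301";
                            name: "advisor";
                            model: string;
                            caching?: { type: "ephemeral" }; // Assumed BetaCacheControlEphemeral shape.
                            max_tokens?: number;
                            max_uses?: number;
                          }

                          // Hypothetical helper: builds the entry and enforces the documented minimums.
                          function advisorTool(model: string, maxTokens: number, maxUses: number): AdvisorTool {
                            if (maxTokens < 1024) throw new RangeError("max_tokens must be at least 1024");
                            if (maxUses < 1) throw new RangeError("max_uses must be at least 1");
                            return {
                              type: "advisor_20260301",
                              name: "advisor",
                              model,
                              caching: { type: "ephemeral" }, // Cache the advisor's own prompt.
                              max_tokens: maxTokens,
                              max_uses: maxUses,
                            };
                          }

                          // Placeholder model and limits.
                          const advisor = advisorTool("claude-opus-5-5", 2048, 3);
                          console.log(JSON.stringify(advisor));
                          ```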

                        - `BetaToolSearchToolBM25_20251119 object`

                          - `type: "tool_search_tool_bm25_20251119" or "tool_search_tool_bm25"`

                            - `"tool_search_tool_bm25_20251119"`

                            - `"tool_search_tool_bm25"`

                          - `name: "tool_search_tool_bm25"`

                            Name of the tool.

                            The model calls the tool by this name, and the name appears in `tool_use` blocks.

                          - `allowed_callers: optional array of "direct" or "code_execution_20250825" or "code_execution_20260120" or "code_execution_20260521"`

                            - `"direct"`

                            - `"code_execution_20250825"`

                            - `"code_execution_20260120"`

                            - `"code_execution_20260521"`

                          - `cache_control: optional BetaCacheControlEphemeral or null`

                            Create a cache control breakpoint at this content block.

                          - `defer_loading: optional boolean`

                            If `true`, the tool is not included in the initial system prompt. It is loaded only when tool search returns it through a `tool_reference`.

                          - `strict: optional boolean`

                            When `true`, guarantees schema validation of tool names and inputs.

                        - `BetaToolSearchToolRegex20251119 object`

                          - `type: "tool_search_tool_regex_20251119" or "tool_search_tool_regex"`

                            - `"tool_search_tool_regex_20251119"`

                            - `"tool_search_tool_regex"`

                          - `name: "tool_search_tool_regex"`

                            Name of the tool.

                            The model calls the tool by this name, and the name appears in `tool_use` blocks.

                          - `allowed_callers: optional array of "direct" or "code_execution_20250825" or "code_execution_20260120" or "code_execution_20260521"`

                            - `"direct"`

                            - `"code_execution_20250825"`

                            - `"code_execution_20260120"`

                            - `"code_execution_20260521"`

                          - `cache_control: optional BetaCacheControlEphemeral or null`

                            Create a cache control breakpoint at this content block.

                          - `defer_loading: optional boolean`

                            If `true`, the tool is not included in the initial system prompt. It is loaded only when tool search returns it through a `tool_reference`.

                          - `strict: optional boolean`

                            When `true`, guarantees schema validation of tool names and inputs.
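
                          One way to pair a tool search tool with `defer_loading` is sketched here: the search tool loads up front and another tool waits to be discovered. The `get_invoice` tool is hypothetical, and treating an omitted `defer_loading` as `false` is an assumption.

                          ```typescript
                          interface ToolEntry {
                            name: string;
                            type?: string;
                            description?: string;
                            input_schema?: object;
                            defer_loading?: boolean;
                          }

                          const tools: ToolEntry[] = [
                            // The search tool is not deferred, so the model can use it right away.
                            { type: "tool_search_tool_regex_20251119", name: "tool_search_tool_regex" },
                            // Hypothetical custom tool, loaded only when tool search returns it.
                            {
                              name: "get_invoice",
                              description: "Look up an invoice by ID.",
                              input_schema: { type: "object", properties: { id: { type: "string" } } },
                              defer_loading: true,
                            },
                          ];

                          // Assumption: an omitted defer_loading behaves like false.
                          const loadedUpFront = tools
                            .filter((tool) => tool.defer_loading !== true)
                            .map((tool) => tool.name);
                          console.log(loadedUpFront.join(",")); // prints "tool_search_tool_regex"
                          ```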

                        - `BetaMCPToolset object`

                          Configuration for a group of tools from an MCP server.

                          Sets `enabled` and `defer_loading` for all tools from an MCP server,
                          with optional per-tool overrides.

                          - `type: "mcp_toolset"`

                          - `mcp_server_name: string`

                            Name of the MCP server whose tools this toolset configures.

                            minLength: 1, maxLength: 255

                          - `cache_control: optional BetaCacheControlEphemeral or null`

                            Create a cache control breakpoint at this content block.

                          - `configs: optional map[BetaMCPToolConfig] or null`

                            Configuration overrides for specific tools, keyed by tool name.

                            - `defer_loading: optional boolean`

                            - `enabled: optional boolean`

                          - `default_config: optional BetaMCPToolDefaultConfig`

                            Default configuration applied to all tools from this server.

                            - `defer_loading: optional boolean`

                            - `enabled: optional boolean`

                          - `tools: optional array of BetaMCPToolParam or null`

                            A pinned copy of the server's tool listing. When present, the server is not asked for its tools before sampling, and the toolset consists of exactly these entries, with `default_config` and `configs` applied. Copy it from the `mcp_tool_listing` block of an earlier response.

                            - `input_schema: map[unknown]`

                              The tool's input schema as the MCP server lists it, verbatim.

                            - `name: string`

                              The tool's name as the MCP server lists it (not prefixed with the server name).

                              minLength: 1

                            - `description: optional string or null`

                              The tool's description as the MCP server lists it.
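
                          The sketch below models how `configs` might override `default_config` to form an allowlist. It assumes a field-by-field merge, and assumes `enabled: true` and `defer_loading: false` when neither level sets a value. The helper, server name, and tool names are hypothetical.

                          ```typescript
                          interface ToolConfig {
                            enabled?: boolean;
                            defer_loading?: boolean;
                          }

                          interface MCPToolset {
                            type: "mcp_toolset";
                            mcp_server_name: string;
                            default_config?: ToolConfig;
                            configs?: Record<string, ToolConfig> | null;
                          }

                          // Hypothetical helper: a per-tool value wins over default_config, which
                          // wins over the assumed base values (enabled, not deferred).
                          function effectiveConfig(toolset: MCPToolset, toolName: string): Required<ToolConfig> {
                            const perTool = toolset.configs?.[toolName];
                            const defaults = toolset.default_config;
                            return {
                              enabled: perTool?.enabled ?? defaults?.enabled ?? true,
                              defer_loading: perTool?.defer_loading ?? defaults?.defer_loading ?? false,
                            };
                          }

                          // Disable everything by default, then enable one hypothetical tool.
                          const toolset: MCPToolset = {
                            type: "mcp_toolset",
                            mcp_server_name: "docs-server",
                            default_config: { enabled: false },
                            configs: { search_docs: { enabled: true } },
                          };
                          console.log(effectiveConfig(toolset, "search_docs").enabled); // true
                          console.log(effectiveConfig(toolset, "delete_doc").enabled); // false
                          ```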

                        - `BetaWaitTool20261101 object`

                          The tool the model calls when it has nothing to do until a running
                          tool call returns a result.

                          Declare it from the first request of a conversation, so that `tools` does not
                          change midway. A request must declare it once `messages` holds a `tool_result`
                          whose `status` is `running`, or a later result for the same call.

                          The API does not wait. After a `wait` call, send your next request when a
                          result is ready, or when any `timeout_seconds` in the `wait` call's input or
                          your `max_wait_seconds` has passed. In that request, answer the `wait` call
                          with a `tool_result` of its own, and send each ready result as a `tool_result`
                          with the `tool_use_id` of the call that it belongs to.

                          - `type: "wait_20261101"`

                          - `name: "wait"`

                            Name of the tool.

                            The model calls the tool by this name, and the name appears in `tool_use` blocks.

                          - `cache_control: optional BetaCacheControlEphemeral or null`

                            Create a cache control breakpoint at this content block.

                          - `max_wait_seconds: optional number`

                            The longest that one wait may last, in seconds. The model is told this limit. The API does not enforce it, so your code must end the wait.

                            minimum: 1, maximum: 86400
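
                          Because your code must end the wait, a client needs a deadline and a reply for the `wait` call. A minimal sketch, with hypothetical helpers and IDs; the text returned for the `wait` call itself is an assumption.

                          ```typescript
                          interface ToolResult {
                            type: "tool_result";
                            tool_use_id: string;
                            content: string;
                          }

                          // Hypothetical helper: the wait ends at the earlier of the two limits.
                          function waitLimitSeconds(timeoutSeconds?: number, maxWaitSeconds?: number): number {
                            return Math.min(timeoutSeconds ?? Infinity, maxWaitSeconds ?? Infinity);
                          }

                          // Hypothetical helper: answers the wait call, then adds each ready result
                          // under the tool_use_id of the call it belongs to.
                          function resultsAfterWait(
                            waitCallId: string,
                            ready: { toolUseId: string; output: string }[],
                          ): ToolResult[] {
                            const results: ToolResult[] = [
                              // Assumed reply text for the wait call.
                              { type: "tool_result", tool_use_id: waitCallId, content: "Wait ended." },
                            ];
                            for (const item of ready) {
                              results.push({ type: "tool_result", tool_use_id: item.toolUseId, content: item.output });
                            }
                            return results;
                          }

                          console.log(waitLimitSeconds(600, 300)); // 300
                          const waitResults = resultsAfterWait("toolu_wait", [
                            { toolUseId: "toolu_build", output: "Build finished." },
                          ]);
                          console.log(waitResults.length); // 2
                          ```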

                  - `cache_control: optional BetaCacheControlEphemeral or null`

                    Create a cache control breakpoint at this content block.

                - `BetaRequestToolRemovalBlock object`

                  Mid-conversation directive to withdraw a tool.

                  `tool` references a tool (or MCP toolset) by name: one declared in the
                  request's `tools` or defined earlier in `messages`. The referenced tool
                  is not offered to the model from this point in the conversation onward.

                  - `type: "tool_removal"`

                  - `tool: BetaToolChangeToolReference or BetaToolChangeMCPToolReference or BetaToolChangeMCPToolsetReference`

                    - `BetaToolChangeToolReference object`

                      Reference to a single tool, by the name the model uses to call it: a
                      tool declared in `tools` or defined by an earlier `tool_addition`
                      block. Does not accept the composed `{server}_{name}` form the server
                      assigns to MCP-resolved tools; use `mcp_tool_reference` or
                      `mcp_toolset_reference` for those.

                    - `BetaToolChangeMCPToolReference object`

                      Reference to a single MCP tool by its server and remote name: the
                      same `server_name`/`name` pair that `mcp_tool_use` carries.

                    - `BetaToolChangeMCPToolsetReference object`

                      Reference to every tool in the named MCP server's toolset.

                  - `cache_control: optional BetaCacheControlEphemeral or null`

                    Create a cache control breakpoint at this content block.

            - `BetaRequestToolAdditionBlock object`

              Mid-conversation directive to make a tool available.

              `tool` is a reference to a tool (or MCP toolset) declared in the
              request's `tools`. Under the `inline-tools-2026-09-15` beta it may
              instead be a reference to a tool defined earlier in `messages`, or a
              `tool_definition` object that carries an inline tool definition in
              `definition` (the same object a `tools` entry holds). An `mcp_toolset`
              definition also requires `mcp-client-2026-09-15` or a later MCP beta. The tool is
              offered to the model from this point in the conversation onward.

            - `BetaRequestToolRemovalBlock object`

              Mid-conversation directive to withdraw a tool.

              `tool` references a tool (or MCP toolset) by name: one declared in the
              request's `tools` or defined earlier in `messages`. The referenced tool
              is not offered to the model from this point in the conversation onward.
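
              Addition and removal directives take effect in conversation order, so replaying them shows which tools remain offered. This is a client-side sketch for single-tool references only. The `{ type: "tool_reference", name }` shape is assumed, and the helper and tool names are hypothetical.

              ```typescript
              interface ToolDirective {
                type: "tool_addition" | "tool_removal";
                tool: { type: "tool_reference"; name: string }; // Assumed reference shape.
              }

              // Hypothetical helper: applies directives in order to the initially offered tools.
              function offeredTools(initial: string[], directives: ToolDirective[]): string[] {
                let offered = initial.slice();
                for (const directive of directives) {
                  // Drop any existing entry first so an addition never creates a duplicate.
                  offered = offered.filter((toolName) => toolName !== directive.tool.name);
                  if (directive.type === "tool_addition") offered.push(directive.tool.name);
                }
                return offered;
              }

              const offeredNow = offeredTools(["search", "deploy"], [
                { type: "tool_removal", tool: { type: "tool_reference", name: "deploy" } },
                { type: "tool_addition", tool: { type: "tool_reference", name: "rollback" } },
              ]);
              console.log(offeredNow.join(",")); // prints "search,rollback"
              ```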

            - `BetaMCPToolListingBlockParam object`

              The tool listing an MCP server returned while an earlier response was
              produced, as that response carried it. Send the assistant message back
              unchanged, this block included, and the server uses this listing for the
              matching `mcp_toolset` instead of asking the MCP server again.

              - `type: "mcp_tool_listing"`

              - `mcp_server_name: string`

                The name of the MCP server this listing came from, as `mcp_servers` declares it.

                minLength: 1, maxLength: 255

              - `tools: array of BetaMCPToolParam`

                The server's tools, exactly as the response listed them.

                - `input_schema: map[unknown]`

                  The tool's input schema as the MCP server lists it, verbatim.

                - `name: string`

                  The tool's name as the MCP server lists it (not prefixed with the server name).

                  minLength: 1

                - `description: optional string or null`

                  The tool's description as the MCP server lists it.
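
              The same listing can also be copied into the `tools` field of an `mcp_toolset` to pin it. A minimal sketch; the `pinnedToolset` helper, server name, and tool are hypothetical.

              ```typescript
              interface MCPToolParam {
                name: string;
                input_schema: Record<string, unknown>;
                description?: string | null;
              }

              interface MCPToolListing {
                type: "mcp_tool_listing";
                mcp_server_name: string;
                tools: MCPToolParam[];
              }

              // Hypothetical helper: copies the listed tools, unchanged, into a toolset entry.
              function pinnedToolset(listing: MCPToolListing) {
                return {
                  type: "mcp_toolset" as const,
                  mcp_server_name: listing.mcp_server_name,
                  tools: listing.tools,
                };
              }

              // Placeholder listing standing in for a block from an earlier response.
              const listing: MCPToolListing = {
                type: "mcp_tool_listing",
                mcp_server_name: "docs-server",
                tools: [{ name: "search_docs", input_schema: { type: "object" } }],
              };
              const pinned = pinnedToolset(listing);
              console.log(JSON.stringify(pinned));
              ```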

            - `BetaFallbackBlockParam object`

              A `fallback` block echoed back from a prior response.

              Accepted in `messages[].content` and not rendered into the prompt; not
              validated against the request's `fallbacks` chain or top-level `model`.

              When you send the assistant turn back, keep this block in its
              original position. The block marks the boundary between content produced
              before and after a fallback hop, and the server relies on that boundary
              to validate the turn. When runs of thinking blocks sit on both sides of the
              boundary, omitting the block merges them into one span the server cannot
              validate, and the request is rejected. Moving the block into the middle of
              a single run is also rejected. Between non-thinking blocks, the block's
              placement has no effect on thinking validation.

              Some blocks from before the turn's final `fallback` block must be left
              out when you send the turn back, and no `tool_result` is sent for a
              `tool_use` block you left out.

              See the [refusals and fallback guide](https://platform.claude.com/docs/en/build-with-claude/refusals-and-fallback?sdk=http#continuing-the-conversation) to learn which blocks to keep.

              - `type: "fallback"`

              - `from: BetaFallbackInfoParam`

                Identifies one hop of a fallback transition.

                - `model: Model`

                  The model that will complete your prompt.

                  See [models](https://docs.anthropic.com/en/docs/models-overview) for additional details and options.

              - `to: BetaFallbackInfoParam`

                Identifies one hop of a fallback transition.

              - `trigger: optional unknown`

                The response block's `trigger`, echoed verbatim. Accepted and ignored by the server; any object or `null` is allowed.
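
              A minimal sketch of echoing a turn back: it preserves block order, keeps every `fallback` block, and collects only the `tool_use` IDs that still need a `tool_result`. The `echoTurn` helper is hypothetical, and the text-only predicate is a placeholder for the rules in the refusals and fallback guide.

              ```typescript
              interface ContentBlock {
                type: string;
                id?: string;
                [key: string]: unknown;
              }

              // Hypothetical helper: filters only blocks that precede the final fallback block.
              function echoTurn(blocks: ContentBlock[], keepEarlier: (block: ContentBlock) => boolean) {
                // -1 when there is no fallback block, in which case every block is kept.
                const boundary = blocks.map((block) => block.type).lastIndexOf("fallback");
                const content = blocks.filter(
                  (block, index) => index >= boundary || block.type === "fallback" || keepEarlier(block),
                );
                // Send a tool_result only for tool_use blocks that were kept.
                const toolUseIds = content
                  .filter((block) => block.type === "tool_use")
                  .map((block) => block.id);
                return { content, toolUseIds };
              }

              const echoed = echoTurn(
                [
                  { type: "text", text: "Starting." },
                  { type: "tool_use", id: "toolu_a" },
                  { type: "fallback" }, // from, to, and trigger omitted for brevity.
                  { type: "tool_use", id: "toolu_b" },
                ],
                (block) => block.type === "text", // Placeholder rule, not the documented one.
              );
              console.log(echoed.toolUseIds.join(",")); // prints "toolu_b"
              ```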

        - `role: "user"`

      - `BetaAssistantMessageParam object`

        - `content: BetaMessageContentParam`

        - `role: "assistant"`

      - `BetaSystemMessageParam object`

        - `role: "system"`

        - `clear_at: optional "next_user_message" or "never" or null`

          How long this system message's text stays visible to the model. `"never"` (the default) renders it on every request that includes it. `"next_user_message"` renders it only for the user turn it follows: once a later `role: "user"` message exists in `messages`, the message stays in the array (send it unchanged) but is no longer shown to the model. Only permitted on `role: "system"` messages.

          - `"next_user_message"`

          - `"never"`

        - `content: optional string or array of BetaTextBlockParam or BetaRequestToolAdditionBlock or BetaRequestToolRemovalBlock`

          - `string`

          - `Blocks = array of BetaTextBlockParam or BetaRequestToolAdditionBlock or BetaRequestToolRemovalBlock`

            - `BetaTextBlockParam object`

            - `BetaRequestToolAdditionBlock object`

              Mid-conversation directive to make a tool available.

              `tool` is a reference to a tool (or MCP toolset) declared in the
              request's `tools`. Under the `inline-tools-2026-09-15` beta it may
              instead be a reference to a tool defined earlier in `messages`, or a
              `tool_definition` object that carries an inline tool definition in
              `definition` (the same object a `tools` entry holds). An `mcp_toolset`
              definition also requires `mcp-client-2026-09-15` or a later MCP beta. The tool is
              offered to the model from this point in the conversation onward.

            - `BetaRequestToolRemovalBlock object`

              Mid-conversation directive to withdraw a tool.

              `tool` references a tool (or MCP toolset) by name: one declared in the
              request's `tools` or defined earlier in `messages`. The referenced tool
              is not offered to the model from this point in the conversation onward.

        - `output_config: optional BetaSystemMessageOutputConfig or null`

          Per-message output configuration on a `role: "system"` input message.

          Fields here apply per turn; `format` remains top-level only. An
          empty `{}` is accepted on a message that carries content; a message
          with neither `content` nor `output_config` fields is rejected.

          - `effort: optional "low" or "medium" or "high" or 2 more or null`

            How much effort the model should put into its response. Higher effort levels may result in more thorough analysis but take longer.

            Valid values are `low`, `medium`, `high`, `xhigh`, and `max`.

            - `"low"`

            - `"medium"`

            - `"high"`

            - `"xhigh"`

            - `"max"`
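
        The `clear_at` rule can be modeled locally to see which messages the model is shown. This sketch only illustrates the rule; the request still sends the full array unchanged. The `shownToModel` helper and message text are hypothetical.

        ```typescript
        interface InputMessage {
          role: "user" | "assistant" | "system";
          content: string;
          clear_at?: "next_user_message" | "never" | null;
        }

        // Hypothetical helper: hides a "next_user_message" system message once a
        // later user message exists in the array.
        function shownToModel(messages: InputMessage[]): InputMessage[] {
          const lastUser = messages.map((message) => message.role).lastIndexOf("user");
          return messages.filter(
            (message, index) =>
              !(message.role === "system" && message.clear_at === "next_user_message" && index < lastUser),
          );
        }

        const conversation: InputMessage[] = [
          { role: "user", content: "Summarize the report." },
          { role: "system", content: "Answer in one sentence.", clear_at: "next_user_message" },
          { role: "assistant", content: "The report covers the quarter." },
          { role: "user", content: "Now give details." },
        ];

        // First turn: the system message is shown.
        console.log(shownToModel(conversation.slice(0, 2)).length); // 2
        // Second turn: the system message is sent but not shown.
        console.log(shownToModel(conversation).length); // 3
        ```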

    - `model: Model`

      The model that will complete your prompt.

      See [models](https://docs.anthropic.com/en/docs/models-overview) for additional details and options.

    - `billing_policy: optional BetaBillingPolicy or null`

      Declares which organization is billed for this request. `{"type": "billing_policy", "bill_to": "user_profile"}` bills the customer behind the user profile named in the `anthropic-user-profile-id` header, instead of your organization. If that customer has not linked an Anthropic organization to the profile, or has not allowed your organization to bill it, the request is rejected rather than billed to you. Omit the field, or send `"bill_to": "self"` (the default), to be billed as usual.

      Message Batches does not currently support billing the customer behind a user profile. In a batch, omit the field or send `"bill_to": "self"`. A request in a batch that sets `"bill_to": "user_profile"` gets an `errored` result with an `invalid_request_error`, nobody is billed for it, and the batch's other requests run as usual.

      - `type: "billing_policy"`

      - `bill_to: optional BetaBillTo`

        Who is billed. `self`, the default, bills your organization, as if `billing_policy` were omitted. `user_profile` bills the customer behind the user profile the request names; if that customer has not linked an Anthropic organization to the profile, or has not allowed your organization to bill it, the request is rejected rather than billed to you.

        - `"self"`

        - `"user_profile"`
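
      Since a batch request with `"bill_to": "user_profile"` produces an `errored` result, a client might flag such requests before submitting. A minimal sketch; the helper and `custom_id` values are hypothetical, and `params` shows only the fields the check needs.

      ```typescript
      interface BatchRequest {
        custom_id: string;
        params: {
          model: string; // Other required Messages API fields omitted for brevity.
          billing_policy?: { type: "billing_policy"; bill_to?: "self" | "user_profile" } | null;
        };
      }

      // Hypothetical helper: returns the IDs of requests a batch cannot bill as asked.
      function unsupportedBilling(requests: BatchRequest[]): string[] {
        return requests
          .filter((request) => request.params.billing_policy?.bill_to === "user_profile")
          .map((request) => request.custom_id);
      }

      const batchRequests: BatchRequest[] = [
        { custom_id: "req-1", params: { model: "claude-sonnet-5-5" } },
        {
          custom_id: "req-2",
          params: {
            model: "claude-sonnet-5-5",
            billing_policy: { type: "billing_policy", bill_to: "user_profile" },
          },
        },
      ];
      console.log(unsupportedBilling(batchRequests).join(",")); // prints "req-2"
      ```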

    - `cache_control: optional BetaCacheControlEphemeral or null`

      Top-level cache control automatically applies a `cache_control` marker to the last cacheable block in the request.

    - `compaction: optional BetaCompactionConfig or null`

      Compaction configuration.

      When set on `POST /v1/messages`, the request is a compaction request: the conversation in `messages` is summarized, and the response holds only the resulting `compaction` block, with a `stop_reason` of `"compaction"`. Later requests send that block first in `messages`, in place of the messages it summarizes.

      `POST /v1/messages/count_tokens` accepts this parameter and ignores it: the count it returns is for the conversation in `messages` as sent. Cannot be combined with `context_management`.

      - `type: "summarize"`

      - `instructions: optional string or null`

        Replaces the server's default summarization prompt for this request. An empty or whitespace-only value counts as absent.

        maxLength: 16384
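
      A minimal sketch of attaching `compaction` to request parameters while checking the documented constraints. The `withCompaction` helper and the instruction text are hypothetical.

      ```typescript
      interface CompactionConfig {
        type: "summarize";
        instructions?: string;
      }

      // Hypothetical helper: returns a copy of params with compaction set.
      function withCompaction(params: Record<string, unknown>, instructions?: string) {
        if (params.context_management != null) {
          throw new Error("compaction cannot be combined with context_management");
        }
        const compaction: CompactionConfig = { type: "summarize" };
        // Empty or whitespace-only instructions count as absent, so leave them out.
        if (instructions !== undefined && instructions.trim() !== "") {
          // The documented maxLength is 16384.
          if (instructions.length > 16384) throw new RangeError("instructions too long");
          compaction.instructions = instructions;
        }
        return { ...params, compaction };
      }

      const compactParams = withCompaction(
        { model: "claude-sonnet-5-5", messages: [] }, // Placeholder parameters.
        "Keep open action items.",
      );
      console.log(JSON.stringify(compactParams.compaction));
      ```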

    - `container: optional BetaContainerParams or string or null`

      Container identifier for reuse across requests.

      - `BetaContainerParams object`

        Container parameters with skills to be loaded.

        - `id: optional string or null`

          Container ID.

        - `skills: optional array of BetaSkillParams or null`

          List of skills to load in the container.

          maxItems: 20

          - `type: "anthropic" or "custom"`

            Type of skill: either `anthropic` (built-in) or `custom` (user-defined).

            - `"anthropic"`

            - `"custom"`

          - `skill_id: string`

            Skill ID.

            minLength: 1, maxLength: 64

          - `version: optional string`

            Skill version, or `latest` for the most recent version.

            minLength: 1, maxLength: 64

      - `string`
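
      A minimal sketch of the object form of `container`, with client-side checks for the documented limits. The `containerParams` helper and the skill and container IDs are hypothetical.

      ```typescript
      interface SkillParams {
        type: "anthropic" | "custom";
        skill_id: string;
        version?: string;
      }

      // Hypothetical helper: checks the skill count and ID lengths, then builds the object.
      function containerParams(skills: SkillParams[], id?: string) {
        if (skills.length > 20) throw new RangeError("at most 20 skills are allowed");
        for (const skill of skills) {
          if (skill.skill_id.length < 1 || skill.skill_id.length > 64) {
            throw new RangeError("skill_id must be 1 to 64 characters");
          }
        }
        // id is nullable; pass an earlier container ID to reuse that container.
        return { id: id ?? null, skills };
      }

      const containerConfig = containerParams(
        [{ type: "custom", skill_id: "skill_example", version: "latest" }], // Placeholder skill.
        "container_example", // Placeholder container ID.
      );
      console.log(JSON.stringify(containerConfig));
      ```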

    - `context_management: optional BetaContextManagementConfig or null`

      Context management configuration.

      Controls how Claude manages context across multiple requests, such as whether to clear tool results.

      - `edits: optional array of BetaClearToolUses20250919Edit or BetaClearThinking20251015Edit or BetaCompact20260112Edit`

        List of context management edits to apply.

        - `BetaClearToolUses20250919Edit object`

          - `type: "clear_tool_uses_20250919"`

          - `clear_at_least: optional BetaInputTokensClearAtLeast or null`

            Minimum number of tokens to clear when the edit is triggered. Context is modified only if at least this many tokens can be removed.

            - `type: "input_tokens"`

            - `value: number`

              minimum: 0

          - `clear_tool_inputs: optional boolean or array of string or null`

            Pass a boolean to control whether all tool inputs are cleared, or a list to specify which tool inputs to clear.

            - `boolean`

            - `array of string`

          - `exclude_tools: optional array of string or null`

            Names of tools whose uses are never cleared.

          - `keep: optional BetaToolUsesKeep`

            Number of tool uses to retain in the conversation.

            - `type: "tool_uses"`

            - `value: number`

              minimum: 0

          - `trigger: optional BetaInputTokensTrigger or BetaToolUsesTrigger`

            Condition that triggers the context management strategy.

            - `BetaInputTokensTrigger object`

              - `type: "input_tokens"`

              - `value: number`

                minimum: 1

            - `BetaToolUsesTrigger object`

              - `type: "tool_uses"`

              - `value: number`

                minimum: 1

        - `BetaClearThinking20251015Edit object`

          - `type: "clear_thinking_20251015"`

          - `keep: optional BetaThinkingTurns or BetaAllThinkingTurns or "all"`

            Number of most recent assistant turns whose thinking blocks are kept. Thinking blocks are removed from older turns.

            - `BetaThinkingTurns object`

              - `type: "thinking_turns"`

              - `value: number`

                minimum: 1

            - `BetaAllThinkingTurns object`

              - `type: "all"`

            - `"all"`

        - `BetaCompact20260112Edit object`

          Automatically compacts older context when the configured trigger threshold is reached.

          - `type: "compact_20260112"`

          - `instructions: optional string or null`

            Additional instructions for summarization.

          - `pause_after_compaction: optional boolean`

            Whether to pause after compaction and return the compaction block to the user.

          - `trigger: optional BetaInputTokensTrigger or null`

            When to trigger compaction. Defaults to 150000 input tokens.
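
      The sketch below shows a sample `context_management` value. The thresholds and tool name are hypothetical.

      ```typescript
      // Placeholder thresholds and tool name.
      const contextManagement = {
        edits: [
          { type: "clear_thinking_20251015", keep: { type: "thinking_turns", value: 2 } },
          {
            type: "clear_tool_uses_20250919",
            trigger: { type: "input_tokens", value: 100000 },
            keep: { type: "tool_uses", value: 3 },
            clear_at_least: { type: "input_tokens", value: 5000 },
            exclude_tools: ["read_notes"],
          },
        ],
      };
      ```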

    - `diagnostics: optional BetaDiagnosticsParam or null`

      Request-level diagnostics. Supply `previous_message_id` to have the response include `diagnostics.cache_miss_reason` explaining any prompt-cache divergence from that prior request.

      - `previous_message_id: optional string or null`

        The `id` (`msg_...`) from this client's previous `/v1/messages` response. The server compares that request's prompt fingerprint against this one and returns `diagnostics.cache_miss_reason` when the prompt-cache prefix could not be reused. Pass `null` on the first turn to opt in without a prior message to compare.

        maxLength: 256
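
      A minimal sketch of building `diagnostics` turn by turn: `null` on the first turn, then the previous response's `id`. The `diagnosticsFor` helper and the message ID are hypothetical.

      ```typescript
      interface DiagnosticsParam {
        previous_message_id: string | null;
      }

      // Hypothetical helper: pass the previous response, or nothing on the first turn.
      function diagnosticsFor(previous?: { id: string }): DiagnosticsParam {
        const id = previous?.id ?? null;
        if (id !== null && id.length > 256) throw new RangeError("previous_message_id too long");
        return { previous_message_id: id };
      }

      const firstTurn = diagnosticsFor(); // Opts in with nothing to compare.
      const secondTurn = diagnosticsFor({ id: "msg_example" }); // Placeholder ID.
      console.log(JSON.stringify([firstTurn, secondTurn]));
      ```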

    - `fallback_credit_token: optional string or BetaFallbackCreditTokenParam or null`

      The `fallback_credit_token` from a prior refusal's `stop_details`.

      When a preceding request was refused and returned a `fallback_credit_token`,
      pass that token here on the retry. The retry's cache-creation tokens for the
      prefix that was warm on the refused model are then billed at the cache-read
      rate.

      The token must be redeemed by the same organization and workspace, with the
      same request body, on an eligible fallback model, on the same platform, and
      within 5 minutes of the refusal. A mismatch returns a 400 error.

      The request body may optionally be extended by one appended `assistant`
      message whose content is the partial text (with any trailing whitespace
      stripped from the final text block) and the paired server-tool blocks
      streamed before the refusal. This appended-assistant form is not available
      for requests with `output_format` set or a forced `tool_choice`.

      A token minted in the middle of a server-tool loop whose partial content was
      continuable may only be redeemed with the appended-assistant form. If an
      exact-body retry is rejected with a 400 error saying the token must be
      redeemed by continuing the partial response, retry with the
      appended-assistant form instead.

      When the appended-assistant form is used on a model that otherwise disallows
      assistant-turn prefill, this token also authorizes that one prefill.

      - `string`

      - `BetaFallbackCreditTokenParam object`

        Object form of `fallback_credit_token`: the token plus a redemption
        mode.

        Requires `anthropic-beta: fallback-credit-2026-07-01`; without that
        header the field accepts the bare string only. The bare string and the
        mode-less object are equivalent (both select `strict`), so wrapping
        an existing token changes nothing by itself.

        - `token: string`

          The opaque `fallback_credit_token` from a prior refusal's `stop_details`. This is the same string the bare-string form carries.

          minLength: 1, maxLength: 2048

        - `mode: optional "strict" or "best_effort"`

          How a failing token affects the retry. With `strict` (the default, and the bare-string behavior), a failing redemption returns a 400 error and the retry is not served. With `best_effort`, the retry is served either way: a token-layer failure does not reject the request, the retry proceeds at normal price, and the outcome is reported in the response's `usage.fallback_credit`. Two failures reject the request in both modes: a malformed token, and combining `fallback_credit_token` with `fallbacks`.

          - `"strict"`

          - `"best_effort"`
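
      A minimal sketch of an appended-assistant retry body that uses the object form of the token. It handles text-only partial output and omits server-tool blocks. The helper, model names, and token are hypothetical, and treating `tool_choice` types `any` and `tool` as forced is an assumption.

      ```typescript
      interface RequestBody {
        model: string;
        messages: { role: string; content: unknown }[];
        output_format?: unknown;
        tool_choice?: { type: string };
      }

      const REDEMPTION_WINDOW_MS = 5 * 60 * 1000;

      // Hypothetical helper: same body, fallback model, one appended assistant message.
      function continuationRetry(
        original: RequestBody,
        fallbackModel: string,
        token: string,
        partialText: string,
        msSinceRefusal: number,
      ) {
        if (msSinceRefusal > REDEMPTION_WINDOW_MS) throw new Error("redemption window has passed");
        // Assumption: "any" and "tool" are the forced tool_choice types.
        const choice = original.tool_choice?.type;
        if (original.output_format != null || choice === "any" || choice === "tool") {
          throw new Error("appended-assistant form is not available for this request");
        }
        const text = partialText.replace(/\s+$/, ""); // Strip trailing whitespace.
        return {
          ...original,
          model: fallbackModel,
          messages: [...original.messages, { role: "assistant", content: [{ type: "text", text }] }],
          // The object form requires the fallback-credit-2026-07-01 beta header.
          fallback_credit_token: { token, mode: "best_effort" as const },
        };
      }

      const retryBody = continuationRetry(
        { model: "claude-opus-5-5", messages: [{ role: "user", content: "Hello" }] },
        "claude-sonnet-5-5", // Placeholder; must be an eligible fallback model.
        "token_example",
        "Partial answer \n",
        60000,
      );
      console.log(retryBody.messages.length); // 2
      ```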

    - `fallbacks: optional BetaFallbacksParam or null`

      Opt-in server-side retry on one or more substitute models when the requested model declines for policy reasons. Entries are tried in order: if the first entry also declines, the second is tried, and so on. Some models don't support fallbacks; on those models, a list of fallback models returns a 400 error. See [Server-side fallback](https://platform.claude.com/docs/en/build-with-claude/refusals-and-fallback?sdk=http#server-side-fallback).

      The string `"default"` selects the requested model's server-defined default fallback configuration. If you send `"default"` for a model that doesn't support fallbacks, the request runs on the requested model alone, so a declined request stays declined.

      - `array of BetaFallbackParam`

        - `model: Model`

          The substitute model that will complete your prompt in this fallback attempt.

          See [models](https://docs.anthropic.com/en/docs/models-overview) for additional details and options.

        - `max_tokens: optional number or null`

          The `max_tokens` for the fallback attempt that uses this `fallbacks` entry's `model`, in place of the request's `max_tokens`. If you leave it out or set it to `null`, the attempt uses the request's `max_tokens`.

          See the [refusals and fallback guide](https://platform.claude.com/docs/en/build-with-claude/refusals-and-fallback?sdk=http#naming-your-own-fallback-models) to learn more about fallback entries.

        - `output_config: optional BetaOutputConfig or null`

          Output parameters for the fallback attempt that uses this `fallbacks` entry's `model`, combined with the request's `output_config` one field at a time.

          - `format`: If you leave it out, the attempt uses the request's `format`. If you set it to `null`, the attempt runs without a format.
          - `effort`: If you leave it out, the attempt uses the request's `effort` when `model` supports that level with the attempt's `thinking`. If the request doesn't set `effort`, if `model` doesn't support the level, or if you set `effort` to `null`, the attempt runs at the default effort of `model`.
          - `task_budget`: If you leave it out, the attempt uses the request's `task_budget` when `model` accepts a task budget of that size. If the request doesn't set `task_budget`, if `model` doesn't accept it, or if you set `task_budget` to `null`, the attempt runs without a task budget.

          Set `output_config` to `null` to run the attempt without a format or a task budget, at the default effort of `model`.

          These rules apply with the `server-side-fallback-2026-07-01` beta header.

          - `effort: optional "low" or "medium" or "high" or 2 more or null`

            How much effort the model should put into its response. Higher effort levels may result in more thorough analysis but take longer.

            Valid values are `low`, `medium`, `high`, `xhigh`, and `max`.

            - `"low"`

            - `"medium"`

            - `"high"`

            - `"xhigh"`

            - `"max"`

          - `format: optional BetaJSONOutputFormat or null`

            A schema that specifies Claude's output format in responses. See [structured outputs](https://platform.claude.com/docs/en/build-with-claude/structured-outputs?sdk=http).

            - `type: "json_schema"`

            - `schema: map[unknown]`

              The JSON schema of the format.

          - `task_budget: optional BetaTokenTaskBudget or null`

            Configuration for token budget tracking across contexts.

            - `type: "tokens"`

              The budget type. Currently only `"tokens"` is supported.

            - `total: number`

              Total token budget across all contexts in the session.

              minimum: 1024

            - `remaining: optional number or null`

              Remaining tokens in the budget. Use this to track usage across contexts when implementing compaction client-side. Defaults to `total` if not provided.

              minimum: 0

        - `speed: optional "standard" or "fast" or null`

          The inference speed mode for the fallback attempt that uses this `fallbacks` entry's `model`. If you leave it out, the attempt runs at `fast` speed only when the request sets `speed` to `fast` and your organization can use fast mode on `model`.

          Otherwise, or when you set this field to `null`, the attempt runs at `standard` speed.

          These rules apply with the `server-side-fallback-2026-07-01` beta header.

          - `"standard"`

          - `"fast"`

        - `thinking: optional BetaThinkingConfigEnabled or BetaThinkingConfigDisabled or BetaThinkingConfigBetweenTools or BetaThinkingConfigAdaptive or null`

          The thinking configuration for the fallback attempt that uses this `fallbacks` entry's `model`. If you leave it out, the attempt uses the request's `thinking` when `model` supports that thinking `type`.

          If you leave it out, the request's thinking `type` is `between_tools`, and `model` doesn't support `between_tools`, the attempt uses `disabled` if `model` supports it.

          Otherwise, the attempt uses the thinking `type` that `model` uses when a request leaves out `thinking` in any of these cases: `model` doesn't support the request's thinking `type`, the request doesn't set `thinking`, or you set this field to `null`. The request's `thinking.display` still applies where `model` allows it.

          These rules apply with the `server-side-fallback-2026-07-01` beta header.

          - `BetaThinkingConfigEnabled object`

            - `type: "enabled"`

            - `budget_tokens: number`

              Determines how many tokens Claude can use for its internal reasoning process. Larger budgets can enable more thorough analysis for complex problems, improving response quality.

              Must be ≥1024 and less than `max_tokens`.

              See [extended thinking](https://platform.claude.com/docs/en/build-with-claude/extended-thinking?sdk=http) for details.

              minimum: 1024

            - `block_binding: optional BetaThinkingBlockBinding or null`

              Controls for block binding: what happens when a thinking block this request sends back fails the conversation check. Setting this field to `null`, omitting it, or passing an empty object applies all defaults.

              - `prefix_mismatch_behavior: optional BetaThinkingPrefixMismatchBehavior or null`

                What happens when a thinking block in `messages` fails the conversation check (it was created in a different conversation, or the messages before it have changed since). `"error"`, the default, fails the request with a 400 error. `"drop_block"` removes the failing blocks and lets the request proceed; each removal is reported in `input_transformations`.

                - `"error"`

                - `"drop_block"`

            - `display: optional "summarized" or "omitted" or "updates" or "titles" or null`

              Controls how thinking content appears in the response. When set to `summarized`, thinking is returned normally. When set to `omitted`, thinking content is redacted but a signature is returned for multi-turn continuity. The default depends on the model; see [Controlling thinking display](https://platform.claude.com/docs/en/build-with-claude/thinking?sdk=http#controlling-thinking-display).

              - `"summarized"`

              - `"omitted"`

              - `"updates"`

              - `"titles"`

          - `BetaThinkingConfigDisabled object`

            - `type: "disabled"`

          - `BetaThinkingConfigBetweenTools object`

            - `type: "between_tools"`

          - `BetaThinkingConfigAdaptive object`

            - `type: "adaptive"`

            - `block_binding: optional BetaThinkingBlockBinding or null`

              Controls for block binding: what happens when a thinking block this request sends back fails the conversation check. Setting this field to `null`, omitting it, or passing an empty object applies all defaults.

            - `display: optional "summarized" or "omitted" or "updates" or "titles" or null`

              Controls how thinking content appears in the response. When set to `summarized`, thinking is returned normally. When set to `omitted`, thinking content is redacted but a signature is returned for multi-turn continuity. The default depends on the model; see [Controlling thinking display](https://platform.claude.com/docs/en/build-with-claude/thinking?sdk=http#controlling-thinking-display).

              - `"summarized"`

              - `"omitted"`

              - `"updates"`

              - `"titles"`

      - `"default"`

    - `inference_geo: optional string or null`

      Specifies the geographic region for inference processing. If not specified, the workspace's `default_inference_geo` is used.

    - `mcp_servers: optional array of BetaRequestMCPServerURLDefinition`

      MCP servers to use in this request.

      maxItems: 20

      - `type: "url"`

      - `name: string`

      - `url: string`

      - `authorization_token: optional string or null`

      - `tool_configuration: optional BetaRequestMCPServerToolConfiguration or null`

        - `allowed_tools: optional array of string or null`

        - `enabled: optional boolean or null`

    - `metadata: optional BetaMetadata`

      An object describing metadata about the request.

      - `user_id: optional string or null`

        An external identifier for the user who is associated with the request.

        This should be a UUID, hash value, or other opaque identifier. Anthropic may use this ID to help detect abuse. Do not include any identifying information such as name, email address, or phone number.

        maxLength: 512

    - `output_config: optional BetaOutputConfig`

      Configuration options for the model's output, such as the output format.

    - `resumption: optional BetaResumptionParam or null`

      With `{"type": "enabled"}`, a response that stops because of `max_tokens`, the server timeout, `pause_turn`, or a refusal leaves any incomplete block out of `content`, and `stop_details.resumption` says whether a token is available to continue the turn. After a refusal, the token is for use with another model. `{"type": "disabled"}`, the default, returns no token.

      - `BetaResumptionEnabled object`

        Pause the turn at a limit.

        - `type: "enabled"`

        - `token: optional string or null`

          The token in `stop_details.resumption` of the response that this request continues.

      - `BetaResumptionDisabled object`

        End the response at a limit.

        - `type: "disabled"`

    - `server_timeout_minutes: optional number or null`

      How many minutes the server works on the request: an integer from 15 to 60. The default is 60. The value is an approximate upper bound. A request that is still running at the timeout ends in a `timeout_error`. With `resumption` enabled, it ends with `stop_reason: "server_timeout"` instead, unless it has no new output or the server cannot stop it cleanly. A client that enables `resumption` can set its own timeout to the same value.

      minimum: 15, maximum: 60

    - `service_tier: optional "auto" or "standard_only"`

      Determines whether to use priority capacity (if available) or standard capacity for this request.

      Anthropic offers different levels of service for your API requests. See [service tiers](https://platform.claude.com/docs/en/api/service-tiers?sdk=http) for details.

      - `"auto"`

      - `"standard_only"`

    - `speed: optional "standard" or "fast" or null`

      The inference speed mode for this request. `"fast"` enables high output-tokens-per-second inference.

      Some models require the `fast-mode-2026-02-01` beta header when `speed` is `"fast"`. See [fast mode](https://platform.claude.com/docs/en/build-with-claude/fast-mode?sdk=http) for the models that require it.

      - `"standard"`

      - `"fast"`

    - `stop_sequences: optional array of string`

      Custom text sequences that cause the model to stop generating.

      Our models normally stop when they have naturally completed their turn, which results in a response `stop_reason` of `"end_turn"`.

      Use `stop_sequences` to make the model stop when it encounters custom strings of text. If the model encounters one of the custom sequences, the response `stop_reason` value is `"stop_sequence"` and the response `stop_sequence` value contains the matched stop sequence.

    - `stream: optional boolean`

      Whether to incrementally stream the response using server-sent events. When `true`, SDKs return a raw event stream.

      In the TypeScript, Python and Ruby SDKs, the recommended way to stream is `messages.stream()`. It sets `stream` for you and accumulates the events into the final message. See [Streaming with SDKs](https://platform.claude.com/docs/en/build-with-claude/streaming?sdk=http#streaming-with-sdks) for an example in each language.

    - `system: optional string or array of BetaTextBlockParam`

      System prompt.

      A system prompt is a way of providing context and instructions to Claude, such as specifying a particular goal or role. See our [guide to system prompts](https://platform.claude.com/docs/en/build-with-claude/prompt-engineering/claude-prompting-best-practices?sdk=http#give-claude-a-role).

      - `string`

      - `array of BetaTextBlockParam`

        - `type: "text"`

        - `text: string`

          minLength: 1

        - `cache_control: optional BetaCacheControlEphemeral or null`

          Create a cache control breakpoint at this content block.

        - `citations: optional array of BetaTextCitationParam or null`

    - `thinking: optional BetaThinkingConfigParam`

      Configuration for Claude's thinking.

      With `{"type": "adaptive"}`, Claude decides when and how much to think. With `{"type": "enabled"}` (manual extended thinking), you set a `budget_tokens` of at least 1,024. Thinking tokens count toward your `max_tokens` limit.

      Which `type` values are accepted, and what happens when you omit `thinking`, depend on the model. See [thinking](https://platform.claude.com/docs/en/build-with-claude/thinking?sdk=http#configuring-thinking) for each model's behavior.

      - `BetaThinkingConfigEnabled object`

      - `BetaThinkingConfigDisabled object`

      - `BetaThinkingConfigBetweenTools object`

      - `BetaThinkingConfigAdaptive object`

    - `thread: optional BetaMessageThreadParam or null`

      Server-held conversation state (a Thread). `{"type": "create"}` asks the server to hold this conversation's state under the response's `id`; `{"type": "continue", "previous_message_id": ...}` resumes from a previous response so only the new turn's messages are sent. The response shape is unchanged.

      - `BetaThreadCreateParams object`

        Start holding conversation state under this response's `id`.

        - `type: "create"`

      - `BetaThreadContinueParams object`

        Resume from the response named by `previous_message_id`.

        - `type: "continue"`

        - `previous_message_id: string`

          The `id` of the previous response in this Thread.

    - `tool_choice: optional BetaToolChoice`

      How the model should use the provided tools. The model can use a specific tool, any available tool, decide by itself, or not use tools at all.

      - `BetaToolChoiceAuto object`

        The model will automatically decide whether to use tools.

        - `type: "auto"`

        - `disable_parallel_tool_use: optional boolean`

          Whether to disable parallel tool use.

          Defaults to `false`. If set to `true`, the model will output at most one tool use.

      - `BetaToolChoiceAny object`

        The model will use any available tools.

        - `type: "any"`

        - `disable_parallel_tool_use: optional boolean`

          Whether to disable parallel tool use.

          Defaults to `false`. If set to `true`, the model will output exactly one tool use.

      - `BetaToolChoiceTool object`

        The model will use the tool specified by `tool_choice.name`.

        - `type: "tool"`

        - `name: string`

          The name of the tool to use.

        - `disable_parallel_tool_use: optional boolean`

          Whether to disable parallel tool use.

          Defaults to `false`. If set to `true`, the model will output exactly one tool use.

      - `BetaToolChoiceNone object`

        The model will not be allowed to use tools.

        - `type: "none"`

    - `tools: optional array of BetaToolUnion`

      Definitions of tools that the model may use.

      If you include `tools` in your API request, the model may return `tool_use` content blocks that represent the model's use of those tools. You can then run those tools with the input the model generated and optionally return the results to the model in `tool_result` content blocks.

      There are two types of tools: **client tools** and **server tools**. The behavior described below applies to client tools. Each [server tool](https://platform.claude.com/docs/en/agents-and-tools/tool-use/server-tools?sdk=http) has its own behavior, so see its individual documentation (e.g., the [web search tool](https://platform.claude.com/docs/en/agents-and-tools/tool-use/web-search-tool?sdk=http)).

      Each tool definition includes:

      * `name`: Name of the tool.
      * `description`: Optional but strongly recommended description of the tool.
      * `input_schema`: [JSON schema](https://json-schema.org/draft/2020-12) for the tool `input` shape that the model will produce in `tool_use` output content blocks.

      For example, if you defined `tools` as:

      ```json
      [
        {
          "name": "get_stock_price",
          "description": "Get the current stock price for a given ticker symbol.",
          "input_schema": {
            "type": "object",
            "properties": {
              "ticker": {
                "type": "string",
                "description": "The stock ticker symbol, e.g. AAPL for Apple Inc."
              }
            },
            "required": ["ticker"]
          }
        }
      ]
      ```

      And then asked the model "What's the S&P 500 at today?", the model might produce `tool_use` content blocks in the response like this:

      ```json
      [
        {
          "type": "tool_use",
          "id": "toolu_01D7FLrfh4GYq7yT1ULFeyMV",
          "name": "get_stock_price",
          "input": { "ticker": "^GSPC" }
        }
      ]
      ```

      You might then run your `get_stock_price` tool with `{"ticker": "^GSPC"}` as input and return the following to the model in a subsequent `user` message:

      ```json
      [
        {
          "type": "tool_result",
          "tool_use_id": "toolu_01D7FLrfh4GYq7yT1ULFeyMV",
          "content": "259.75 USD"
        }
      ]
      ```

      Use tools for workflows that run client-side tools and functions, or more generally whenever you want the model to produce output in a particular JSON structure.

      See our [guide](https://platform.claude.com/docs/en/agents-and-tools/tool-use/overview?sdk=http) for more details.

      - `BetaTool object`

      - `BetaToolBash20241022 object`

      - `BetaToolBash20250124 object`

      - `BetaCodeExecutionTool20250522 object`

      - `BetaCodeExecutionTool20250825 object`

      - `BetaCodeExecutionTool20260120 object`

        A `tools` entry for the code execution tool, version `code_execution_20260120`. It adds REPL state persistence to version `code_execution_20250825`.

        REPL state persistence applies with programmatic tool calling. With it, the Python interpreter state, such as variable bindings, persists across requests that reuse the container.

        See the [code execution tool guide](https://platform.claude.com/docs/en/agents-and-tools/tool-use/code-execution-tool?sdk=http#tool-versions) to learn what each tool version adds.

      - `BetaCodeExecutionTool20260521 object`

        Code execution tool with REPL state persistence.

      - `BetaBrowserToolset20260801 object`

        The browser toolset: a single `tools[]` entry (with no `name`) that declares the browser tool family. The model receives the family's tool, and any members disabled via `configs` are removed from its schema.

      - `BetaToolComputerUse20241022 object`

      - `BetaMemoryTool20250818 object`

      - `BetaToolComputerUse20250124 object`

      - `BetaToolTextEditor20241022 object`

      - `BetaToolComputerUse20251124 object`

      - `BetaComputerToolset20260801 object`

        The computer toolset: a single `tools[]` entry (with no `name`) that declares the computer tool family. The model receives the family's tool, and any members disabled via `configs` are removed from its schema. Every member is enabled by default, including zoom.

        A toolset entry carries only `type`, `configs`, and `cache_control`. The single-tool options `display_number` and `enable_zoom` are not fields of a toolset entry; control zoom with `configs.zoom.enabled` instead.

      - `BetaToolTextEditor20250124 object`

      - `BetaToolTextEditor20250429 object`

      - `BetaToolTextEditor20250728 object`

      - `BetaWebSearchTool20250305 object`

      - `BetaWebFetchTool20250910 object`

      - `BetaWebSearchTool20260209 object`

      - `BetaWebFetchTool20260209 object`

      - `BetaWebFetchTool20260309 object`

        Web fetch tool with a `use_cache` parameter for bypassing cached content.

      - `BetaWebSearchTool20260318 object`

      - `BetaWebFetchTool20260318 object`

      - `BetaAdvisorTool20260301 object`

      - `BetaToolSearchToolBM25_20251119 object`

      - `BetaToolSearchToolRegex20251119 object`

      - `BetaMCPToolset object`

        Configuration for a group of tools from an MCP server.

        Configures the enabled status and `defer_loading` for all tools from an MCP server, with optional per-tool overrides.

      - `BetaWaitTool20261101 object`

        The tool that the model calls when it has nothing to do until a running tool call has a result.

        Declare it from the first request of a conversation, so that `tools` does not change midway. A request must declare it once `messages` holds a `tool_result` whose `status` is `running`, or a later result for the same call.

        The API does not wait. After a `wait` call, send your next request when a result is ready, or when any `timeout_seconds` in the `wait` call's input or your `max_wait_seconds` has passed. In that request, answer the `wait` call with a `tool_result` of its own, and send each ready result as a `tool_result` with the `tool_use_id` of the call that it belongs to.

    - `output_format: optional BetaJSONOutputFormat or null`

      **Deprecated**: Use `output_config.format` instead. This parameter will be removed in a future release.

      A schema that specifies Claude's output format in responses. `output_config.format` replaces this parameter. See [structured outputs](https://platform.claude.com/docs/en/build-with-claude/structured-outputs?sdk=http).
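
The inheritance rules for a `fallbacks` entry's `effort` and `speed` can be sketched as two lookups. This is a minimal illustration of the rules above, not the server's implementation. The function names and the sentinel words `unset`, `null`, and `model_default` are hypothetical, and the sketch assumes an explicitly set value is used as given.

```bash
# Hypothetical helper. $1: the entry's effort ("unset", "null", or a level),
# $2: the request's effort ("unset" or a level),
# $3: "yes" if the fallback model supports the request's level.
fallback_effort() {
  case "$1" in
    null) echo "model_default" ;;
    unset)
      if [ "$2" != "unset" ] && [ "$3" = "yes" ]; then
        echo "$2"
      else
        echo "model_default"
      fi
      ;;
    *) echo "$1" ;; # Assumption: an explicit level is used as given.
  esac
}

# Hypothetical helper. $1: the entry's speed ("unset", "null", or a mode),
# $2: the request's speed, $3: "yes" if the organization can use fast mode on the model.
fallback_speed() {
  case "$1" in
    null) echo "standard" ;;
    unset)
      if [ "$2" = "fast" ] && [ "$3" = "yes" ]; then
        echo "fast"
      else
        echo "standard"
      fi
      ;;
    *) echo "$1" ;; # Assumption: an explicit mode is used as given.
  esac
}

fallback_effort unset high yes # prints: high
fallback_speed unset fast no   # prints: standard
```

Omitting a field and setting it to `null` differ: omitting it can inherit the request's value, while `null` opts out of inheritance.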
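
The rules for a `fallbacks` entry's `thinking` depend on the order in which the conditions are checked. A minimal sketch of that order follows, assuming the caller already knows which thinking types the fallback model supports. The helper names, the sentinel words `unset`, `null`, and `model_default`, and the lists of supported types are hypothetical.

```bash
# Hypothetical helper: succeeds if type $1 appears in the space-separated list $2.
supports() {
  case " $2 " in
    *" $1 "*) return 0 ;;
    *) return 1 ;;
  esac
}

# Hypothetical helper. $1: the entry's thinking type ("unset", "null", or a type),
# $2: the request's thinking type ("unset" or a type),
# $3: space-separated types the fallback model supports (assumed known).
fallback_thinking() {
  if [ "$1" = "null" ]; then
    echo "model_default"
  elif [ "$1" != "unset" ]; then
    echo "$1" # Assumption: an explicit type is used as given.
  elif [ "$2" = "unset" ]; then
    echo "model_default"
  elif supports "$2" "$3"; then
    echo "$2"
  elif [ "$2" = "between_tools" ] && supports disabled "$3"; then
    echo "disabled"
  else
    echo "model_default"
  fi
}

fallback_thinking unset between_tools "adaptive disabled" # prints: disabled
```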
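
A continuation sets `token` in `resumption` to the token in `stop_details.resumption` of the response it continues. This minimal sketch builds the `resumption` and `server_timeout_minutes` fields of a `params` object. The function name and the token value are hypothetical, and the sketch does not JSON-escape the token.

```bash
# Hypothetical helper. $1: server timeout in minutes (15 to 60),
# $2: optional token from a previous response's stop_details.resumption.
resumption_fields() {
  if [ "$1" -lt 15 ] || [ "$1" -gt 60 ]; then
    echo "server_timeout_minutes must be from 15 to 60" >&2
    return 1
  fi
  if [ -n "${2:-}" ]; then
    # The token is inserted as is, without JSON escaping.
    printf '{"resumption": {"type": "enabled", "token": "%s"}, "server_timeout_minutes": %d}\n' "$2" "$1"
  else
    printf '{"resumption": {"type": "enabled"}, "server_timeout_minutes": %d}\n' "$1"
  fi
}

resumption_fields 30               # First request: no token yet.
resumption_fields 30 example-token # Continuation with a placeholder token.
```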
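
With `thread`, the first turn uses `create` and each later turn sends only its new messages with `continue`. A minimal sketch of both `params` shapes follows. The function name and the message ID `msg_example` are hypothetical, and the sketch assumes the text needs no JSON escaping.

```bash
# Hypothetical helper. $1: user text, $2: optional id of the previous response.
thread_params() {
  if [ -n "${2:-}" ]; then
    thread="{\"type\": \"continue\", \"previous_message_id\": \"$2\"}"
  else
    thread='{"type": "create"}'
  fi
  # Assumption: $1 contains no quotes, backslashes, or newlines.
  printf '{"model": "claude-opus-5-5", "max_tokens": 1024, "thread": %s, "messages": [{"role": "user", "content": "%s"}]}\n' \
    "$thread" "$1"
}

thread_params "Hello, world"             # First turn.
thread_params "Tell me more" msg_example # Later turn with a placeholder id.
```

Because `previous_message_id` is the `id` of an existing response, a `continue` request would typically take it from an earlier result rather than from another request in the same batch.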
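
`tools` and `tool_choice` are set per request, so each entry in a batch carries its own copy. This minimal sketch builds a batch body that allows at most one `get_stock_price` call per request. The company names, prompts, and `custom_id` values are hypothetical.

```bash
# Tool definition from the get_stock_price example, shortened.
tools='[{"name": "get_stock_price", "description": "Get the current stock price for a given ticker symbol.", "input_schema": {"type": "object", "properties": {"ticker": {"type": "string"}}, "required": ["ticker"]}}]'

# Let the model decide; disabling parallel use yields at most one tool use.
tool_choice='{"type": "auto", "disable_parallel_tool_use": true}'

requests=""
for company in Apple Microsoft; do # Hypothetical inputs.
  item=$(printf '{"custom_id": "price-%s", "params": {"model": "claude-opus-5-5", "max_tokens": 1024, "tools": %s, "tool_choice": %s, "messages": [{"role": "user", "content": "What is %s trading at?"}]}}' \
    "$company" "$tools" "$tool_choice" "$company")
  # Prepend the existing items and a comma only when the list is non-empty.
  requests="${requests:+$requests, }$item"
done

body="{\"requests\": [$requests]}"
printf '%s\n' "$body"
```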
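
The `system`, `stop_sequences`, and `metadata` fields can be combined in one `params` object. This minimal sketch derives an opaque `user_id` by hashing an internal identifier and marks the system prompt as a cache breakpoint. The salt, identifier, prompt text, and stop sequence are hypothetical; it assumes `sha256sum` is installed and that `{"type": "ephemeral"}` is the `cache_control` value you want.

```bash
# Hypothetical values; keep a real salt secret and out of source control.
salt="example-salt"
internal_id="customer-42"

# sha256sum prints "<hash>  -" for stdin; keep only the 64-character hex digest.
user_id=$(printf '%s:%s' "$salt" "$internal_id" | sha256sum | cut -d' ' -f1)

params=$(printf '{
  "model": "claude-opus-5-5",
  "max_tokens": 1024,
  "system": [{"type": "text", "text": "End every answer with END.", "cache_control": {"type": "ephemeral"}}],
  "stop_sequences": ["END"],
  "metadata": {"user_id": "%s"},
  "messages": [{"role": "user", "content": "Hello, world"}]
}' "$user_id")
printf '%s\n' "$params"
```

The digest fits within the 512-character limit on `user_id` and does not expose the internal identifier directly.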

## Returns

- `BetaMessageBatch object`

  - `type: "message_batch"`

    Object type.

    For Message Batches, this is always `"message_batch"`.

    default: message_batch

  - `id: string`

    Unique object identifier.

    The format and length of IDs may change over time.

  - `archived_at: string or null`

    RFC 3339 datetime string representing the time at which the Message Batch was archived and its results became unavailable.

    format: date-time

  - `cancel_initiated_at: string or null`

    RFC 3339 datetime string representing the time at which cancellation was initiated for the Message Batch. Specified only if cancellation was initiated.

    format: date-time

  - `created_at: string`

    RFC 3339 datetime string representing the time at which the Message Batch was created.

    format: date-time

  - `ended_at: string or null`

    RFC 3339 datetime string representing the time at which processing for the Message Batch ended. Specified only once processing ends.

    Processing ends when every request in a Message Batch has succeeded, errored, been canceled, or expired.

    format: date-time

  - `expires_at: string`

    RFC 3339 datetime string representing the time at which the Message Batch will expire and end processing, which is 24 hours after creation.

    format: date-time

  - `processing_status: "in_progress" or "canceling" or "ended"`

    Processing status of the Message Batch.

    - `"in_progress"`

    - `"canceling"`

    - `"ended"`

  - `request_counts: BetaMessageBatchRequestCounts`

    Tallies requests within the Message Batch, categorized by their status.

    Requests start as `processing` and move to one of the other statuses only once processing of the entire batch ends. The sum of all values always matches the total number of requests in the batch.

    - `canceled: number`

      Number of requests in the Message Batch that have been canceled.

      This is zero until processing of the entire Message Batch has ended.

      default: 0

    - `errored: number`

      Number of requests in the Message Batch that encountered an error.

      This is zero until processing of the entire Message Batch has ended.

      default: 0

    - `expired: number`

      Number of requests in the Message Batch that have expired.

      This is zero until processing of the entire Message Batch has ended.

      default: 0

    - `processing: number`

      Number of requests in the Message Batch that are processing.

      default: 0

    - `succeeded: number`

      Number of requests in the Message Batch that have completed successfully.

      This is zero until processing of the entire Message Batch has ended.

      default: 0

  - `results_url: string or null`

    URL to a `.jsonl` file containing the results of the Message Batch requests. Specified only once processing ends.

    Results in the file are not guaranteed to be in the same order as requests. Use the `custom_id` field to match results to requests.
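
Because result order is not guaranteed, look results up by `custom_id` rather than by line position. A minimal sketch follows. The sample lines are abbreviated, hypothetical stand-ins for the real `.jsonl` contents, `result_for` is a hypothetical helper, and the lookup assumes IDs contain no regular-expression metacharacters.

```bash
# Hypothetical, abbreviated results, deliberately out of request order.
results='{"custom_id":"my-custom-id-2","result":{"type":"errored"}}
{"custom_id":"my-custom-id-1","result":{"type":"succeeded"}}'

# Hypothetical helper: print the JSONL line on stdin whose custom_id is $1.
# The closing quote in the pattern keeps "id-1" from matching "id-10".
result_for() {
  grep -E "\"custom_id\": *\"$1\""
}

printf '%s\n' "$results" | result_for my-custom-id-1
```

A JSON-aware tool is safer for real result files, since text matching can also hit strings nested inside message content.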

## Errors

Any method can also return the general [HTTP errors](https://platform.claude.com/docs/en/api/errors?sdk=http).

Each code below is the value of `error.details.error_code` in the response body.

- `claude_code_key_creator_not_member` (HTTP status 400)

  The API key belongs to the Claude Code workspace, and the user who created it is no longer a member of the organization or of that workspace.

- `cmek_key_disabled` (HTTP status 400)

  The workspace's customer-managed encryption key is disabled or revoked. Re-enable the key, then retry.

- `organization_on_hold` (HTTP status 400)

  Anthropic has disabled the organization for trust and safety reasons. An organization disabled for any other reason, such as billing, does not get this code. `appeal_url`, when present, is where the organization can appeal.

- `workspace_human_review_disabled` (HTTP status 400)

  The request's Workspace has Human Review turned off, and this operation is not available there. Use a Workspace with Human Review on.

- `linked_billing_required` (HTTP status 403)

  The organization can only send requests that are billed to a customer through Linked billing. This request doesn't bill a user profile, or it bills one that's linked to the organization itself. Set `billing_policy.bill_to` to `"user_profile"` and name the customer's user profile in the `anthropic-user-profile-id` header.

- `enforced_spend_limit_reached` (HTTP status 429)

  The organization has crossed the monthly API usage threshold of its API tier.
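
Several of these codes share an HTTP status, so a client may want to branch on `error.details.error_code` instead. This minimal sketch maps each code to a short hint drawn from the descriptions above. The function name and the abbreviated sample body are hypothetical.

```bash
# Hypothetical helper: read an error body on stdin and print a short hint.
error_hint() {
  code=$(sed -n 's/.*"error_code": *"\([^"]*\)".*/\1/p')
  case "$code" in
    claude_code_key_creator_not_member) echo "key creator is no longer a member" ;;
    cmek_key_disabled) echo "re-enable the encryption key, then retry" ;;
    organization_on_hold) echo "see appeal_url, if present" ;;
    workspace_human_review_disabled) echo "use a Workspace with Human Review on" ;;
    linked_billing_required) echo "bill the request to a customer user profile" ;;
    enforced_spend_limit_reached) echo "monthly usage threshold reached" ;;
    *) echo "handle as a general HTTP error" ;;
  esac
}

# Hypothetical, abbreviated error body.
echo '{"error": {"details": {"error_code": "cmek_key_disabled"}}}' | error_hint
# prints: re-enable the encryption key, then retry
```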

## Example

```bash
curl https://api.anthropic.com/v1/messages/batches \
    -H 'Content-Type: application/json' \
    -H 'anthropic-version: 2026-10-21' \
    -H "Authorization: Bearer $ANTHROPIC_API_KEY" \
    -d '{
          "requests": [
            {
              "custom_id": "my-custom-id-1",
              "params": {
                "max_tokens": 1024,
                "messages": [
                  {
                    "content": "Hello, world",
                    "role": "user"
                  }
                ],
                "model": "claude-opus-5-5"
              }
            }
          ]
        }'
```
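
To use the fallback rules described for the `server-side-fallback-2026-07-01` beta, send that value in the `anthropic-beta` header. This minimal sketch adds one `fallbacks` entry that overrides `max_tokens` and resets `effort` to the fallback model's default. `FALLBACK_MODEL`, its placeholder value, and `create_batch` are hypothetical; substitute a model that supports fallbacks.

```bash
# Hypothetical variable: the placeholder is not a real model name.
FALLBACK_MODEL="${FALLBACK_MODEL:-your-fallback-model}"

body=$(printf '{
  "requests": [{
    "custom_id": "my-custom-id-1",
    "params": {
      "model": "claude-opus-5-5",
      "max_tokens": 1024,
      "output_config": {"effort": "high"},
      "fallbacks": [{"model": "%s", "max_tokens": 2048, "output_config": {"effort": null}}],
      "messages": [{"role": "user", "content": "Hello, world"}]
    }
  }]
}' "$FALLBACK_MODEL")

# Hypothetical helper: POST the JSON body in $1. Defined here but not called.
create_batch() {
  curl https://api.anthropic.com/v1/messages/batches \
      -H 'Content-Type: application/json' \
      -H 'anthropic-version: 2026-10-21' \
      -H 'anthropic-beta: server-side-fallback-2026-07-01' \
      -H "Authorization: Bearer $ANTHROPIC_API_KEY" \
      -d "$1"
}
```

Run `create_batch "$body"` to send the request.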

### Response (200)

```json
{
  "id": "msgbatch_013Zva2CMHLNnXjNJJKqJ2EF",
  "archived_at": "2024-08-20T18:37:24.100435Z",
  "cancel_initiated_at": "2024-08-20T18:37:24.100435Z",
  "created_at": "2024-08-20T18:37:24.100435Z",
  "ended_at": "2024-08-20T18:37:24.100435Z",
  "expires_at": "2024-08-20T18:37:24.100435Z",
  "processing_status": "in_progress",
  "request_counts": {
    "canceled": 10,
    "errored": 30,
    "expired": 10,
    "processing": 100,
    "succeeded": 50
  },
  "results_url": "https://api.anthropic.com/v1/messages/batches/msgbatch_013Zva2CMHLNnXjNJJKqJ2EF/results",
  "type": "message_batch"
}
```
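
Results are available only once `processing_status` is `"ended"`, so a client typically polls the batch by `id`. This minimal sketch assumes the batch can be retrieved with `GET /v1/messages/batches/{id}` using the same headers. The helper names and the 60-second interval are hypothetical choices.

```bash
# Hypothetical helper: print the string value of key $1 from JSON on stdin.
# Text matching is assumed sufficient for the flat fields of a batch object.
json_field() {
  sed -n "s/.*\"$1\": *\"\([^\"]*\)\".*/\1/p"
}

# Hypothetical helper: poll batch $1 until it ends, then print results_url.
wait_for_batch() {
  while :; do
    # Assumption: this path retrieves a single Message Batch.
    batch=$(curl -fsS "https://api.anthropic.com/v1/messages/batches/$1" \
        -H 'anthropic-version: 2026-10-21' \
        -H "Authorization: Bearer $ANTHROPIC_API_KEY") || return 1
    if [ "$(printf '%s\n' "$batch" | json_field processing_status)" = "ended" ]; then
      printf '%s\n' "$batch" | json_field results_url
      return 0
    fi
    sleep 60
  done
}

echo '{"processing_status": "in_progress"}' | json_field processing_status # prints: in_progress
```

Call `wait_for_batch` with the `id` from the create response, such as `msgbatch_013Zva2CMHLNnXjNJJKqJ2EF`.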

## Example (Claude Platform on AWS)

```bash
curl "https://aws-external-anthropic.$AWS_REGION.api.aws/v1/messages/batches" \
    -H 'Content-Type: application/json' \
    -H 'anthropic-version: 2026-10-21' \
    --aws-sigv4 "aws:amz:$AWS_REGION:aws-external-anthropic" \
    --user "$AWS_ACCESS_KEY_ID:$AWS_SECRET_ACCESS_KEY" \
    -H "x-amz-security-token: $AWS_SESSION_TOKEN" \
    -H "anthropic-workspace-id: $ANTHROPIC_AWS_WORKSPACE_ID" \
    -d '{
          "requests": [
            {
              "custom_id": "my-custom-id-1",
              "params": {
                "max_tokens": 1024,
                "messages": [
                  {
                    "content": "Hello, world",
                    "role": "user"
                  }
                ],
                "model": "claude-opus-5-5"
              }
            }
          ]
        }'
```

## Example (Google Cloud, Anthropic managed)

```bash
curl "https://claude.googleapis.com/v1/projects/$ANTHROPIC_GOOGLE_CLOUD_PROJECT/locations/global/workspaces/$ANTHROPIC_GOOGLE_CLOUD_WORKSPACE_ID/invoke/v1/messages/batches" \
    -H 'Content-Type: application/json' \
    -H 'anthropic-version: 2026-10-21' \
    -H "Authorization: Bearer $(gcloud auth application-default print-access-token)" \
    -d '{
          "requests": [
            {
              "custom_id": "my-custom-id-1",
              "params": {
                "max_tokens": 1024,
                "messages": [
                  {
                    "content": "Hello, world",
                    "role": "user"
                  }
                ],
                "model": "claude-opus-5-5"
              }
            }
          ]
        }'
```
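
The three platform examples send the same request body and differ in URL and authentication. A minimal sketch for selecting the URL follows; `batches_url` and the platform labels `anthropic`, `aws`, and `gcp` are hypothetical, and authentication options still need to be set per platform as shown in each example.

```bash
# Hypothetical helper: print the batches endpoint for platform label $1.
# ${VAR:?} aborts with an error if a required variable is unset or empty.
batches_url() {
  case "$1" in
    anthropic) echo "https://api.anthropic.com/v1/messages/batches" ;;
    aws) echo "https://aws-external-anthropic.${AWS_REGION:?}.api.aws/v1/messages/batches" ;;
    gcp) echo "https://claude.googleapis.com/v1/projects/${ANTHROPIC_GOOGLE_CLOUD_PROJECT:?}/locations/global/workspaces/${ANTHROPIC_GOOGLE_CLOUD_WORKSPACE_ID:?}/invoke/v1/messages/batches" ;;
    *) echo "unknown platform: $1" >&2; return 1 ;;
  esac
}

batches_url anthropic # prints: https://api.anthropic.com/v1/messages/batches
```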