---
title: Create a Telemetry Destination
url: https://platform.claude.com/docs/en/api/beta/organization/telemetry_destinations/create
---

# Create a Telemetry Destination

**POST** `/v1/organizations/telemetry_destinations`

Register an OpenTelemetry destination for the organization.

The destination starts in state `enabled`. An organization can have at most 10 destinations, including disabled ones.

See the [OpenTelemetry export guide](https://platform.claude.com/docs/en/manage-claude/opentelemetry/api?sdk=http#add-a-destination) to learn more about adding a destination.

## Headers

- `"anthropic-version": optional string`

  The version of the Claude API you want to use.

  Read more in the [versioning and version history guide](https://platform.claude.com/docs/en/api/versioning?sdk=http).

- `"anthropic-beta": optional array of AnthropicBeta`

  The beta version or versions you want to use.

  - `string`

  - `"computer-use-2024-10-22"`

  - `"computer-use-2025-01-24"`

  - `"output-128k-2025-02-19"`

  - `"mcp-client-2025-04-04"`

  - `"mcp-client-2025-11-20"`

  - `"dev-full-thinking-2025-05-14"`

  - `"interleaved-thinking-2025-05-14"`

  - `"code-execution-2025-05-22"`

  - `"context-1m-2025-08-07"`

  - `"context-management-2025-06-27"`

  - `"model-context-window-exceeded-2025-08-26"`

  - `"fast-mode-2026-02-01"`

  - `"output-300k-2026-03-24"`

  - `"user-profiles-2026-03-24"`

  - `"user-profiles-2026-08-18"`

  - `"user-profiles-2026-09-04"`

  - `"advisor-tool-2026-03-01"`

  - `"managed-agents-2026-04-01"`

  - `"dreaming-2026-04-21"`

  - `"thinking-token-count-2026-05-13"`

  - `"server-side-fallback-2026-06-01"`

  - `"server-side-fallback-2026-07-01"`

  - `"fallback-credit-2026-06-01"`

  - `"fallback-credit-2026-07-01"`

  - `"agent-memory-2026-07-22"`

  - `"mid-conversation-tool-changes-2026-07-01"`

  - `"compact-2026-01-12"`

  - `"computer-use-2025-11-24"`

  - `"mcp-tunnels-2026-06-22"`

  - `"structured-outputs-2025-11-13"`

  - `"task-budgets-2026-03-13"`

  - `"thinking-display-updates-2026-08-18"`

  - `"mid-conversation-output-config-2026-07-01"`

  - `"thinking-binding-controls-2026-08-01"`

  - `"mid-conversation-system-clear-at-2026-08-21"`

  - `"compact-2026-09-04"`

  - `"inline-tools-2026-09-15"`

  - `"mcp-client-2026-09-15"`

  - `"ce-plugins-2026-09-01"`

  - `"spend-limit-reads-2026-09-26"`

  - `"telemetry-destinations-2026-08-11"`

  - `"webhooks-2026-10-07"`

  - `"admin-user-sign-out-2026-10-08"`

  - `"message-threads-2026-08-12"`

  - `"analytics-usage-cost-2026-08-24"`

  - `"experimental-claude-tag-2026-10-21"`

  - `"admin-ip-allowlist-2026-10-22"`

  - `"ce-claude-code-managed-settings-2026-10-06"`

  - `"ce-connectors-2026-09-16"`

  - `"ce-project-tags-2026-10-09"`

  - `"efs-2026-10-01"`

  - `"google-managed-data-controls-2026-09-01"`

  - `"mcp-client-2026-11-21"`

  - `"platform-efs-attestation-2026-11-05"`

  - `"resumption-2026-10-08"`

  - `"thinking-display-titles-2026-12-01"`

  - `"user-profiles-billing-2026-10-01"`
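Because `anthropic-beta` takes an array, a raw HTTP request has to serialize the values into a header. The following is a minimal sketch, assuming the values are sent as one comma-separated header line. The `beta_header` helper is hypothetical, and this page doesn't state whether the endpoint requires `telemetry-destinations-2026-08-11`, so that value is only an illustration.

```bash
# Hypothetical helper: join beta names into one anthropic-beta header line.
# Assumption: multiple values are comma-separated.
beta_header() {
  joined=$(printf '%s,' "$@")                  # append a comma to each name
  printf 'anthropic-beta: %s\n' "${joined%,}"  # drop the trailing comma
}

beta_header telemetry-destinations-2026-08-11
# prints: anthropic-beta: telemetry-destinations-2026-08-11
```

You could pass the result to curl as `-H "$(beta_header telemetry-destinations-2026-08-11)"`.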

## Body parameters

- `endpoint_url: string`

  The base URL of your collector's OTLP/HTTP endpoint, for example `https://gateway.example.com`.

  The URL must use `https` and a hostname, not an IP address. The port, if given, must be 443. The URL must not contain a query string, a fragment, or a username and password. At most 2,048 characters.

  A path prefix, such as `/otlp`, is allowed. Don't include the per-signal path (`/v1/traces`), because the API appends it on delivery. If your collector takes traces on another path, also set `traces.endpoint_url`.

  minLength: 1, maxLength: 2048

- `workspaces: BetaTelemetryDestinationWorkspacesParams`

  Which of the organization's workspaces the destination covers.

  - `BetaTelemetryDestinationWorkspacesAllParams object`

    Cover every workspace of the organization. Doesn't take `workspace_ids`.

    An update that sets `all` empties the destination's workspace list.

    - `type: "all"`

  - `BetaTelemetryDestinationWorkspacesIncludeParams object`

    Cover only the workspaces on the list.

    - `type: "include"`

    - `workspace_ids: optional array of string`

      The IDs of the workspaces on the destination's list (`wrkspc_...`). At most 100 per request.

      On create, these workspaces become the destination's list. If you leave `workspace_ids` out, the list starts empty. If the API refuses one of the IDs, it doesn't create the destination.

      On update, `workspace_ids` replaces the whole list. A workspace that stays on the list keeps its entry and its `created_at`. An empty array empties the list.

      If you leave `workspace_ids` out and the type stays the same, the list doesn't change. If you leave it out and the type changes, the new list starts empty. After a change to `include` without `workspace_ids`, the destination doesn't cover any workspace until one is added. After a change to `exclude` without `workspace_ids`, it covers every workspace.

      An ID sent more than once is added once. An archived workspace can't be added to a list. An update can keep an archived workspace that is already on the list.

  - `BetaTelemetryDestinationWorkspacesExcludeParams object`

    Cover every workspace of the organization except the workspaces on the list.

    - `type: "exclude"`

    - `workspace_ids: optional array of string`

      The IDs of the workspaces on the destination's list (`wrkspc_...`). At most 100 per request.

      On create, these workspaces become the destination's list. If you leave `workspace_ids` out, the list starts empty. If the API refuses one of the IDs, it doesn't create the destination.

      On update, `workspace_ids` replaces the whole list. A workspace that stays on the list keeps its entry and its `created_at`. An empty array empties the list.

      If you leave `workspace_ids` out and the type stays the same, the list doesn't change. If you leave it out and the type changes, the new list starts empty. After a change to `include` without `workspace_ids`, the destination doesn't cover any workspace until one is added. After a change to `exclude` without `workspace_ids`, it covers every workspace.

      An ID sent more than once is added once. An archived workspace can't be added to a list. An update can keep an archived workspace that is already on the list.

- `display_name: optional string or null`

  Human-readable name for the destination, 1 to 255 characters.

- `headers: optional map[string]`

  Request headers that the API sends with every delivery, typically your collector's authentication header (for example `authorization`).

  The API never returns the values. Reads show only `header_names`.

  At most 20 headers. Names are at most 128 characters. Two names can't differ only in case. Values are printable ASCII, at most 4,096 characters, and can't begin or end with a space. Names and values together are at most 16,384 bytes.

  Reserved names are rejected, for example `host`, `cookie`, `user-agent`, and names that start with `content-`, `proxy-`, `x-forwarded-`, or `anthropic-`. For this check, `_` in a name counts as `-`.

- `traces: optional BetaTelemetryDestinationTracesParams or null`

  The settings for the traces that the destination receives. If you leave it out, every setting takes its default.

  - `content_mode: optional BetaTelemetryDestinationContentMode or null`

    What the exported spans contain. Defaults to `metadata_only` on create.

    On update, `null` sets `metadata_only`.

    - `"metadata_only"`

      The spans contain identifiers, timing, status, token counts, and similar metadata. They don't contain prompt text, completion text, or tool inputs and outputs.

    - `"content"`

      The spans contain the same metadata as `metadata_only`, plus message and tool content.

      An organization with a data-handling restriction, such as under HIPAA, can't choose this mode. The API exports only metadata for such an organization, even to a destination that already has `content`.

  - `enabled: optional boolean`

    Whether the destination receives traces. Defaults to `true` on create. It can't be `null`.

  - `endpoint_url: optional string or null`

    The full URL of your collector's traces endpoint, for a collector that takes traces on a path other than `/v1/traces`. The API posts traces to it exactly as given and appends nothing.

    The rules for the destination's `endpoint_url` also apply here, except that any path is allowed. The URL must have the same scheme, host, and port as the destination's `endpoint_url`. At most 2,048 characters.

    On create, `null` is the same as leaving it out. On update, `null` removes it, and the API then posts traces to the destination's `endpoint_url` with `/v1/traces` appended. Changing only this URL keeps the registered headers.

    maxLength: 2048

  - `max_content_bytes: optional number or null`

    The maximum number of bytes of content that one exported span can contain, from 1 up to the API's maximum. `null` sets no bound of its own, so only the API's maximum applies.

    On create, leaving it out is the same as `null`. The error for a value above the maximum states the maximum.

    format: int32
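The URL and header rules above can be checked before you send a request. The following sketch approximates them on the client side. The three helpers are hypothetical and are not part of the API, which remains the authority on what it accepts. The sketch assumes a base URL without a trailing slash, and it knows only the reserved names that this page lists as examples.

```bash
# Hypothetical helper: succeed if $1 appears to satisfy the endpoint_url rules.
check_endpoint_url() {
  url=$1
  [ "${#url}" -le 2048 ] || return 1
  case $url in https://?*) ;; *) return 1 ;; esac                # https only
  case $url in *'?'* | *'#'* | */v1/traces) return 1 ;; esac     # query, fragment, signal path
  rest=${url#https://}
  authority=${rest%%/*}                                          # host and optional port
  case $authority in
    *@* | \[*) return 1 ;;                # credentials or an IPv6 literal
    *:443) host=${authority%:443} ;;      # 443 is the only port allowed
    *) host=$authority ;;
  esac
  case $host in
    *:*) return 1 ;;                      # any other port
    *[!0-9.]*) return 0 ;;                # has a non-numeric character: a hostname
    *) return 1 ;;                        # empty, or an IPv4 address
  esac
}

# Hypothetical helper: print where traces go, given endpoint_url ($1) and an
# optional traces.endpoint_url ($2). Assumption: $1 has no trailing slash.
traces_url() {
  if [ -n "${2:-}" ]; then
    printf '%s\n' "$2"                    # used exactly as given
  else
    printf '%s/v1/traces\n' "$1"          # per-signal path appended
  fi
}

# Hypothetical helper: succeed if $1 matches one of the example reserved names.
# An underscore counts as a hyphen.
is_reserved_header() {
  name=$(printf '%s' "$1" | tr '_' '-')
  case $name in
    host | cookie | user-agent) return 0 ;;
    content-* | proxy-* | x-forwarded-* | anthropic-*) return 0 ;;
    *) return 1 ;;
  esac
}

check_endpoint_url https://gateway.example.com/otlp && echo "looks valid"
traces_url https://gateway.example.com/otlp
# prints: https://gateway.example.com/otlp/v1/traces
```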

## Returns

- `BetaTelemetryDestination object`

  An OpenTelemetry destination: an OTLP/HTTP endpoint, the request headers sent with every delivery to it, what the exported spans contain, and which workspaces it covers. A destination belongs to an organization. A workspace's spans go to every enabled destination that covers it.

  - `type: "telemetry_destination"`

  - `id: string`

    The unique ID of the destination (`tdst_...`).

  - `created_at: string`

    Time the destination was created.

    format: date-time

  - `delivery_health: BetaTelemetryDestinationDeliveryHealth`

    The most recent delivery results for this destination.

    - `traces: BetaTelemetryDestinationSignalDeliveryHealth`

      The most recent results of span deliveries to this destination.

      - `last_error: string or null`

        A message that describes the most recent failed delivery to the destination, or `null` if no delivery has failed yet.

        Examples are `temporary DNS failure`, `TLS failure`, `timeout`, `connection failure`, `invalid address`, `HTTP error (status 503)`, and `redirect (status 301)`. The message is `invalid address` both for a hostname that doesn't exist and for an address that isn't publicly routable. It never contains the endpoint's response body, a header value, a network address, or TLS details.

        `last_error` and `last_error_at` always change together. A later successful delivery doesn't clear them. If `last_success_at` is later than `last_error_at`, a delivery has succeeded since this failure.

        See the [OpenTelemetry export guide](https://platform.claude.com/docs/en/manage-claude/opentelemetry/api?sdk=http#delivery-errors) to learn the likely cause of each error.

      - `last_error_at: string or null`

        Time of the failure that `last_error` describes, or `null` if no delivery has failed yet. Changes together with `last_error`.

        format: date-time

      - `last_success_at: string or null`

        Time of the most recent successful delivery to the destination, or `null` if no delivery has succeeded yet.

        format: date-time

  - `display_name: string or null`

    Human-readable name for the destination, or `null` if none was set.

  - `endpoint_url: string`

    The base URL of the destination's OTLP/HTTP endpoint, exactly as registered.

    The API appends the per-signal path, such as `/v1/traces`, on delivery, unless `traces.endpoint_url` is set.

  - `header_names: array of string`

    Names of the registered request headers. Header values are write-only and are never returned.

  - `state: BetaTelemetryDestinationState`

    Whether the destination receives deliveries.

    - `BetaTelemetryDestinationStateEnabled object`

      The telemetry destination receives the spans of the workspaces that it covers.

      - `type: "enabled"`

    - `BetaTelemetryDestinationStateDisabled object`

      The API doesn't deliver anything to the telemetry destination.

      Spans produced while it is disabled aren't delivered later.

      - `type: "disabled"`

      - `reason: BetaTelemetryDestinationDisabledReason`

        Whether a caller or the API disabled the destination and, if the API did, why. Read-only.

        - `BetaTelemetryDestinationDisabledReasonCaller object`

          A caller disabled the destination with an update that set `state` to `disabled`.

          - `type: "caller"`

        - `BetaTelemetryDestinationDisabledReasonSustainedFailure object`

          The API disabled the destination because deliveries to it kept failing, with no successful delivery in between, for longer than a threshold. Anthropic configures the threshold, and it is not part of this contract. If the most recent failed delivery failed because of an invalid address, the reason is `invalid_address` instead.

          - `type: "sustained_failure"`

        - `BetaTelemetryDestinationDisabledReasonInvalidAddress object`

          The API disabled the destination because deliveries to it failed for longer than the `sustained_failure` threshold, and the most recent failed delivery failed because of an invalid address.

          An address is invalid when the DNS answer says that the endpoint's hostname doesn't exist or doesn't have an address, or when the address that the API would connect to isn't publicly routable or is reserved, for example a loopback, link-local, private-network, or cloud-metadata address. The API doesn't connect to such an address. It retries the delivery a bounded number of times, as it does after a timeout.

          A DNS lookup that times out or ends in a server failure counts as a temporary DNS failure, not an invalid address.

          - `type: "invalid_address"`

        - `BetaTelemetryDestinationDisabledReasonRedirect object`

          The API disabled the destination because the endpoint answered a delivery with a 3xx status. Redirects are never followed, and one such answer disables the destination at once.

          - `type: "redirect"`

  - `traces: BetaTelemetryDestinationTraces`

    The destination's settings for the traces it receives.

    - `content_mode: BetaTelemetryDestinationContentMode`

      What the exported spans contain.

      - `"metadata_only"`

        The spans contain identifiers, timing, status, token counts, and similar metadata. They don't contain prompt text, completion text, or tool inputs and outputs.

      - `"content"`

        The spans contain the same metadata as `metadata_only`, plus message and tool content.

        An organization with a data-handling restriction, such as under HIPAA, can't choose this mode. The API exports only metadata for such an organization, even to a destination that already has `content`.

    - `enabled: boolean`

      Whether the destination receives traces. A destination whose `enabled` is `false` keeps its other settings.

    - `endpoint_url: string or null`

      The full URL that the API posts traces to, exactly as registered, or `null` if the destination doesn't have one.

      When it is `null`, the API posts traces to the destination's `endpoint_url` with `/v1/traces` appended.

    - `max_content_bytes: number or null`

      The maximum number of bytes of content that one exported span can contain, or `null` if only the API's maximum applies.

      Content means model prompts and responses, and tool inputs and outputs. The API shortens longer content to this size before it delivers the span. A destination whose `content_mode` is `metadata_only` keeps this value, which takes effect once `content_mode` is `content`.

      format: int32

  - `updated_at: string`

    Time of the last change to the destination's configuration or state. Changes to `delivery_health` don't change it.

    An update that sets a header value always changes it, even when the value is the same as before. Adding or removing a single workspace on the destination's list doesn't change it. An update that changes the list does.

    format: date-time

  - `workspaces: BetaTelemetryDestinationWorkspaces`

    Which of the organization's workspaces the destination covers.

    - `BetaTelemetryDestinationWorkspacesAll object`

      The destination covers every workspace of the organization, including the default workspace, archived workspaces, and workspaces created later. It doesn't have a list.

      - `type: "all"`

    - `BetaTelemetryDestinationWorkspacesInclude object`

      The destination covers the workspaces on its list, and no others.

      - `type: "include"`

    - `BetaTelemetryDestinationWorkspacesExclude object`

      The destination covers every workspace of the organization except the workspaces on its list. A workspace created later is covered until it is added to the list.

      - `type: "exclude"`
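Two questions come up when you read this object: whether the destination covers a given workspace, and whether deliveries currently succeed. The following sketch shows one way to answer both from the rules above. The helpers, the status labels, and the workspace IDs are hypothetical. It assumes you already know the destination's workspace list, which this object doesn't include, and that both timestamps are UTC strings in the same format, so that they sort as text.

```bash
# Hypothetical helper: succeed if a destination covers a workspace.
# Usage: covers <workspaces.type> <workspace id> [ids on the list...]
covers() {
  kind=$1
  workspace=$2
  shift 2
  listed=no
  for id in "$@"; do
    if [ "$id" = "$workspace" ]; then listed=yes; fi
  done
  case $kind in
    all) return 0 ;;                  # no list, every workspace is covered
    include) [ "$listed" = yes ] ;;   # only workspaces on the list
    exclude) [ "$listed" = no ] ;;    # every workspace not on the list
    *) return 2 ;;                    # unknown type
  esac
}

# Hypothetical helper: summarize delivery_health.traces.
# Usage: delivery_status <last_success_at> <last_error_at>, with '' for null.
# Assumption: both timestamps are UTC and share one format.
delivery_status() {
  if [ -z "$2" ]; then
    if [ -z "$1" ]; then echo no_deliveries; else echo healthy; fi
    return 0
  fi
  latest=$(printf '%s\n%s\n' "$1" "$2" | LC_ALL=C sort | tail -n 1)
  if [ "$latest" = "$2" ]; then echo failing; else echo recovered; fi
}

covers exclude wrkspc_new wrkspc_old && echo covered
delivery_status 2019-12-27T18:12:00.000Z 2019-12-27T18:11:19.117Z
# prints: covered, then recovered
```

A non-null `last_error` alone doesn't mean that deliveries are failing, because a later success doesn't clear it. This is why the sketch compares the two timestamps.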

## Example

```bash
curl https://api.anthropic.com/v1/organizations/telemetry_destinations \
    -H 'Content-Type: application/json' \
    -H 'anthropic-version: 2026-10-21' \
    -H "Authorization: Bearer $ANTHROPIC_API_KEY" \
    -d '{
          "endpoint_url": "https://gateway.example.com",
          "workspaces": {
            "type": "all"
          }
        }'
```

### Response (200)

```json
{
  "id": "id",
  "created_at": "2019-12-27T18:11:19.117Z",
  "delivery_health": {
    "traces": {
      "last_error": "last_error",
      "last_error_at": "2019-12-27T18:11:19.117Z",
      "last_success_at": "2019-12-27T18:11:19.117Z"
    }
  },
  "display_name": "display_name",
  "endpoint_url": "endpoint_url",
  "header_names": [
    "string"
  ],
  "state": {
    "type": "enabled"
  },
  "traces": {
    "content_mode": "metadata_only",
    "enabled": true,
    "endpoint_url": "endpoint_url",
    "max_content_bytes": 0
  },
  "type": "telemetry_destination",
  "updated_at": "2019-12-27T18:11:19.117Z",
  "workspaces": {
    "type": "all"
  }
}
```
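The request above sends only the required parameters. The following sketch shows how the optional ones might fit together: an authentication header for the collector, an `include` list, and content export. Both helpers, the display name, the `/otlp` prefix, and the `Bearer` scheme for the collector are examples for illustration.

```bash
# Hypothetical helper: print a request body.
# Usage: destination_body <collector token> <workspace id>
# Assumption: neither argument contains a quote or backslash (no JSON escaping).
destination_body() {
  cat <<EOF
{
  "endpoint_url": "https://gateway.example.com/otlp",
  "display_name": "Example collector",
  "headers": { "authorization": "Bearer $1" },
  "workspaces": { "type": "include", "workspace_ids": ["$2"] },
  "traces": { "content_mode": "content" }
}
EOF
}

# Hypothetical helper: send the body on stdin, which keeps the collector token
# out of curl's command-line arguments.
create_destination() {
  destination_body "$1" "$2" |
    curl https://api.anthropic.com/v1/organizations/telemetry_destinations \
      -H 'Content-Type: application/json' \
      -H 'anthropic-version: 2026-10-21' \
      -H "Authorization: Bearer $ANTHROPIC_API_KEY" \
      -d @-
}

# Print the body without sending it. Both arguments are placeholders.
destination_body example-token wrkspc_example
```

To send it, call `create_destination` with your collector's token and a real workspace ID. The response lists the header in `header_names` but never returns its value. An organization with a data-handling restriction can't choose `content` and would leave `content_mode` out.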

## Example (Claude Platform on AWS)

```bash
curl "https://aws-external-anthropic.$AWS_REGION.api.aws/v1/organizations/telemetry_destinations" \
    -H 'Content-Type: application/json' \
    -H 'anthropic-version: 2026-10-21' \
    --aws-sigv4 "aws:amz:$AWS_REGION:aws-external-anthropic" \
    --user "$AWS_ACCESS_KEY_ID:$AWS_SECRET_ACCESS_KEY" \
    -H "x-amz-security-token: $AWS_SESSION_TOKEN" \
    -H "anthropic-workspace-id: $ANTHROPIC_AWS_WORKSPACE_ID" \
    -d '{
          "endpoint_url": "https://gateway.example.com",
          "workspaces": {
            "type": "all"
          }
        }'
```

## Example (Google Cloud, Anthropic managed)

```bash
curl "https://claude.googleapis.com/v1/projects/$ANTHROPIC_GOOGLE_CLOUD_PROJECT/locations/global/claudeOrganization/invoke/v1/organizations/telemetry_destinations" \
    -H 'Content-Type: application/json' \
    -H 'anthropic-version: 2026-10-21' \
    -H "Authorization: Bearer $(gcloud auth application-default print-access-token)" \
    -d '{
          "endpoint_url": "https://gateway.example.com",
          "workspaces": {
            "type": "all"
          }
        }'
```