---
title: Create a Vault
url: https://platform.claude.com/docs/en/api/beta/vaults/create
---

# Create a Vault

**POST** `/v1/vaults`

Creates a vault, which stores credentials for use by agents during sessions.

## Headers

- `"anthropic-version": optional string`

  The version of the Claude API you want to use.

  Read more about [versioning and our version history](https://platform.claude.com/docs/en/api/versioning?sdk=http).

- `"anthropic-beta": optional array of AnthropicBeta`

  Although this header is typed as optional, this endpoint is in beta, so requests must include `managed-agents-2026-04-01` in it.

  - `string`

  - `"computer-use-2024-10-22"`

  - `"computer-use-2025-01-24"`

  - `"output-128k-2025-02-19"`

  - `"mcp-client-2025-04-04"`

  - `"mcp-client-2025-11-20"`

  - `"dev-full-thinking-2025-05-14"`

  - `"interleaved-thinking-2025-05-14"`

  - `"code-execution-2025-05-22"`

  - `"context-1m-2025-08-07"`

  - `"context-management-2025-06-27"`

  - `"model-context-window-exceeded-2025-08-26"`

  - `"fast-mode-2026-02-01"`

  - `"output-300k-2026-03-24"`

  - `"user-profiles-2026-03-24"`

  - `"user-profiles-2026-08-18"`

  - `"user-profiles-2026-09-04"`

  - `"advisor-tool-2026-03-01"`

  - `"managed-agents-2026-04-01"`

  - `"dreaming-2026-04-21"`

  - `"thinking-token-count-2026-05-13"`

  - `"server-side-fallback-2026-06-01"`

  - `"server-side-fallback-2026-07-01"`

  - `"fallback-credit-2026-06-01"`

  - `"fallback-credit-2026-07-01"`

  - `"agent-memory-2026-07-22"`

  - `"mid-conversation-tool-changes-2026-07-01"`

  - `"compact-2026-01-12"`

  - `"computer-use-2025-11-24"`

  - `"mcp-tunnels-2026-06-22"`

  - `"structured-outputs-2025-11-13"`

  - `"task-budgets-2026-03-13"`

  - `"thinking-display-updates-2026-08-18"`

  - `"mid-conversation-output-config-2026-07-01"`

  - `"thinking-binding-controls-2026-08-01"`

  - `"mid-conversation-system-clear-at-2026-08-21"`

  - `"compact-2026-09-04"`

  - `"inline-tools-2026-09-15"`

  - `"mcp-client-2026-09-15"`

  - `"ce-plugins-2026-09-01"`

  - `"spend-limit-reads-2026-09-26"`

  - `"telemetry-destinations-2026-08-11"`

  - `"webhooks-2026-10-07"`

  - `"admin-user-sign-out-2026-10-08"`

  - `"message-threads-2026-08-12"`

  - `"analytics-usage-cost-2026-08-24"`

  - `"experimental-claude-tag-2026-10-21"`

  - `"admin-ip-allowlist-2026-10-22"`

  - `"ce-claude-code-managed-settings-2026-10-06"`

  - `"ce-connectors-2026-09-16"`

  - `"ce-project-tags-2026-10-09"`

  - `"efs-2026-10-01"`

  - `"google-managed-data-controls-2026-09-01"`

  - `"mcp-client-2026-11-21"`

  - `"platform-efs-attestation-2026-11-05"`

  - `"resumption-2026-10-08"`

  - `"thinking-display-titles-2026-12-01"`

  - `"user-profiles-billing-2026-10-01"`

- `"anthropic-workspace-id": optional string`

  Selects the Workspace for this request. The value is a Workspace ID (for example, `wrkspc_011CZkZaBF1tNoB5wlCeusgy`).

  Only needed for credentials that can act on more than one Workspace. A credential that belongs to a specific Workspace may omit it; if sent, it must match that Workspace.
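
The header rules above can be sketched as a small shell function that always sends the required beta and adds the Workspace header only when an ID is given. `vault_headers` is a hypothetical helper, the version value is copied from this page's example requests, and several betas are sent in one header, separated by commas.

```bash
# vault_headers is a hypothetical helper, not part of any SDK or CLI.
# Usage: vault_headers [workspace_id] [extra_beta ...]
# Prints one header per line; pass "" as workspace_id to omit that header.
vault_headers() {
  local workspace_id="${1:-}"
  if [ "$#" -gt 0 ]; then
    shift
  fi

  # The managed-agents beta is required for this endpoint.
  local betas='managed-agents-2026-04-01'
  local beta
  for beta in "$@"; do
    # Multiple betas are sent as one comma-separated value.
    betas="$betas,$beta"
  done

  printf '%s\n' \
    'Content-Type: application/json' \
    'anthropic-version: 2026-10-21' \
    "anthropic-beta: $betas"

  # Only needed for credentials that can act on more than one Workspace.
  if [ -n "$workspace_id" ]; then
    printf 'anthropic-workspace-id: %s\n' "$workspace_id"
  fi
}

vault_headers wrkspc_011CZkZaBF1tNoB5wlCeusgy
```

The output can be written to a file and passed to curl 7.55.0 or later with `-H @headers.txt`. Authentication headers are left out so that credentials are not written to disk.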

## Body parameters

- `display_name: string`

  Human-readable name for the vault. Must be 1-255 characters long.

  minLength: 1, maxLength: 255

- `metadata: optional map[string]`

  Arbitrary key-value metadata to attach to the vault. Maximum 16 pairs, with keys up to 64 characters and values up to 512 characters.
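
The limits above can be checked locally before sending a request. This is a minimal sketch: `validate_vault` and its `key=value` argument format are hypothetical, and it measures length with the shell's `${#var}` (characters in bash under a UTF-8 locale).

```bash
# validate_vault is a hypothetical helper, not part of any SDK or CLI.
# Usage: validate_vault display_name [key=value ...]
# Returns 0 if the inputs fit the documented limits, 1 otherwise.
validate_vault() {
  local name="$1"
  shift

  if [ "${#name}" -lt 1 ] || [ "${#name}" -gt 255 ]; then
    echo 'display_name must be 1-255 characters' >&2
    return 1
  fi

  # Each remaining argument is one metadata pair.
  if [ "$#" -gt 16 ]; then
    echo 'metadata allows at most 16 pairs' >&2
    return 1
  fi

  local pair key value
  for pair in "$@"; do
    key="${pair%%=*}"   # text before the first "="
    value="${pair#*=}"  # text after the first "="
    if [ "${#key}" -gt 64 ]; then
      echo "metadata key longer than 64 characters: $key" >&2
      return 1
    fi
    if [ "${#value}" -gt 512 ]; then
      echo "metadata value longer than 512 characters for key: $key" >&2
      return 1
    fi
  done
}

validate_vault 'Example vault' environment=production && echo 'inputs look valid'
```

A local check like this only catches mistakes early; the API remains the authority on what it accepts.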

## Returns

- `BetaManagedAgentsVault object`

  A vault that stores credentials for use by agents during sessions.

  - `type: "vault"`

  - `id: string`

    The unique ID of the vault (`vlt_...`).

  - `archived_at: string or null`

    When the vault was archived, or `null` if it has not been archived.

    format: date-time

  - `created_at: string`

    When the vault was created, as an RFC 3339 timestamp.

    format: date-time

  - `display_name: string`

    Human-readable name for the vault.

  - `metadata: map[string]`

    Arbitrary key-value metadata attached to the vault.

  - `updated_at: string`

    When the vault was last updated, as an RFC 3339 timestamp.

    format: date-time
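
One way to read this object from a script is sketched here, assuming `jq` is installed. `describe_vault` is a hypothetical helper, and the `active` label is a local convention for a `null` `archived_at`, not a value the API returns.

```bash
# describe_vault is a hypothetical helper, not part of any SDK or CLI.
# Assumption: jq is installed.
# Reads a vault object on stdin and prints: id, display_name, status (tab-separated).
describe_vault() {
  # -r prints raw text; -e exits non-zero when select() filters the input out.
  jq -er '
    select(.type == "vault")
    | [
        .id,
        .display_name,
        (if .archived_at == null then "active" else "archived " + .archived_at end)
      ]
    | @tsv
  '
}
```

For example, `describe_vault < response.json` summarizes a saved response. Checking `type` first means a body that is not a vault object produces a non-zero exit status instead of a row of empty fields.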

## Example

```bash
curl https://api.anthropic.com/v1/vaults \
    -H 'Content-Type: application/json' \
    -H 'anthropic-version: 2026-10-21' \
    -H 'anthropic-beta: managed-agents-2026-04-01' \
    -H "Authorization: Bearer $ANTHROPIC_API_KEY" \
    -d '{
          "display_name": "Example vault",
          "metadata": {
            "environment": "production"
          }
        }'
```

### Response (200)

```json
{
  "id": "vlt_011CZkZDLs7fYzm1hXNPeRjv",
  "archived_at": null,
  "created_at": "2026-03-15T10:00:00Z",
  "display_name": "Example vault",
  "metadata": {
    "environment": "production"
  },
  "type": "vault",
  "updated_at": "2026-03-15T10:00:00Z"
}
```
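
To reuse the request above in a script, you can wrap it in a function that builds the body safely and returns only the new vault's ID. This is a minimal sketch, assuming `jq` is installed and `ANTHROPIC_API_KEY` is set; `create_vault` is a hypothetical name.

```bash
# create_vault is a hypothetical helper, not part of any SDK or CLI.
# Assumptions: jq is installed and ANTHROPIC_API_KEY is set.
# Usage: create_vault display_name environment
create_vault() {
  local name="$1" environment="$2" body response

  # jq escapes quotes and newlines, so arbitrary names yield valid JSON.
  body=$(jq -n --arg name "$name" --arg environment "$environment" \
    '{display_name: $name, metadata: {environment: $environment}}') || return 1

  # --fail makes curl exit non-zero on HTTP status 400 or above.
  response=$(curl --silent --show-error --fail https://api.anthropic.com/v1/vaults \
    -H 'Content-Type: application/json' \
    -H 'anthropic-version: 2026-10-21' \
    -H 'anthropic-beta: managed-agents-2026-04-01' \
    -H "Authorization: Bearer $ANTHROPIC_API_KEY" \
    -d "$body") || return 1

  # Print the vlt_... ID; exit non-zero if the body is not a vault object.
  printf '%s' "$response" | jq -er 'select(.type == "vault") | .id'
}
```

For example, `vault_id=$(create_vault 'Example vault' production)` stores the new ID for later use.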

## Example (Claude Platform on AWS)

```bash
# x-amz-security-token applies only to temporary AWS credentials.
curl "https://aws-external-anthropic.$AWS_REGION.api.aws/v1/vaults" \
    -H 'Content-Type: application/json' \
    -H 'anthropic-version: 2026-10-21' \
    -H 'anthropic-beta: managed-agents-2026-04-01' \
    --aws-sigv4 "aws:amz:$AWS_REGION:aws-external-anthropic" \
    --user "$AWS_ACCESS_KEY_ID:$AWS_SECRET_ACCESS_KEY" \
    -H "x-amz-security-token: $AWS_SESSION_TOKEN" \
    -H "anthropic-workspace-id: $ANTHROPIC_AWS_WORKSPACE_ID" \
    -d '{
          "display_name": "Example vault",
          "metadata": {
            "environment": "production"
          }
        }'
```

## Example (Google Cloud, Anthropic managed)

```bash
curl "https://claude.googleapis.com/v1/projects/$ANTHROPIC_GOOGLE_CLOUD_PROJECT/locations/global/workspaces/$ANTHROPIC_GOOGLE_CLOUD_WORKSPACE_ID/invoke/v1/vaults" \
    -H 'Content-Type: application/json' \
    -H 'anthropic-version: 2026-10-21' \
    -H 'anthropic-beta: managed-agents-2026-04-01' \
    -H "Authorization: Bearer $(gcloud auth application-default print-access-token)" \
    -d '{
          "display_name": "Example vault",
          "metadata": {
            "environment": "production"
          }
        }'
```
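
The three example requests send the same body but differ in URL and authentication. A script that targets more than one platform might select the URL as in this sketch, where `vaults_url` and the labels `anthropic`, `aws`, and `gcp` are hypothetical and the URLs and variable names come from the examples above.

```bash
# vaults_url and its platform labels are hypothetical, not part of any SDK or CLI.
# Usage: vaults_url anthropic|aws|gcp
vaults_url() {
  case "$1" in
    anthropic)
      echo 'https://api.anthropic.com/v1/vaults'
      ;;
    aws)
      # ${VAR:?} aborts with an error if the variable is unset or empty.
      echo "https://aws-external-anthropic.${AWS_REGION:?}.api.aws/v1/vaults"
      ;;
    gcp)
      echo "https://claude.googleapis.com/v1/projects/${ANTHROPIC_GOOGLE_CLOUD_PROJECT:?}/locations/global/workspaces/${ANTHROPIC_GOOGLE_CLOUD_WORKSPACE_ID:?}/invoke/v1/vaults"
      ;;
    *)
      echo "unknown platform: $1" >&2
      return 1
      ;;
  esac
}

vaults_url anthropic
```

Authentication still has to be set per platform: an API key, SigV4 signing, or a `gcloud` access token. In these examples the Workspace is passed as a header on AWS but as part of the URL path on Google Cloud.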