---
title: Create Action URL
url: https://platform.claude.com/docs/en/api/beta/user_profiles/action_urls/create
---

# Create Action URL

**POST** `/v1/user_profiles/{user_profile_id}/action_urls`

Create a link that sends the profile's end customer to the Verification Portal.

See [Send an end customer a link to the Verification Portal](https://platform.claude.com/docs/en/manage-claude/user-profiles-verification-portal?sdk=http) for when to create the link and what the end customer sees.

## Path parameters

- `user_profile_id: string`

  The ID of the user profile the action is for (`uprof_...`).
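
A minimal sketch of how the ID fits into the request path. The helper name `action_urls_endpoint` and the sample ID are hypothetical, and the check assumes only that IDs start with `uprof_`.

```bash
# Hypothetical helper: print the action_urls endpoint for a user profile ID.
action_urls_endpoint() {
  case "$1" in
    uprof_?*) ;;  # Assumption: a valid ID is "uprof_" followed by at least one character.
    *)
      echo "expected a uprof_... ID, got: $1" >&2
      return 1
      ;;
  esac
  printf 'https://api.anthropic.com/v1/user_profiles/%s/action_urls\n' "$1"
}

# "uprof_example" is a placeholder, not a real profile ID.
action_urls_endpoint "uprof_example"
```

The prefix check catches an empty or mismatched ID locally. It cannot confirm that the profile exists.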

## Headers

- `"anthropic-version": optional string`

  The version of the Claude API you want to use.

  Read more about [versioning and our version history](https://platform.claude.com/docs/en/api/versioning?sdk=http).

- `"anthropic-beta": optional array of AnthropicBeta`

  Optional header to specify the beta version(s) you want to use.

  - `string`

  - `"computer-use-2024-10-22"`

  - `"computer-use-2025-01-24"`

  - `"output-128k-2025-02-19"`

  - `"mcp-client-2025-04-04"`

  - `"mcp-client-2025-11-20"`

  - `"dev-full-thinking-2025-05-14"`

  - `"interleaved-thinking-2025-05-14"`

  - `"code-execution-2025-05-22"`

  - `"context-1m-2025-08-07"`

  - `"context-management-2025-06-27"`

  - `"model-context-window-exceeded-2025-08-26"`

  - `"fast-mode-2026-02-01"`

  - `"output-300k-2026-03-24"`

  - `"user-profiles-2026-03-24"`

  - `"user-profiles-2026-08-18"`

  - `"user-profiles-2026-09-04"`

  - `"advisor-tool-2026-03-01"`

  - `"managed-agents-2026-04-01"`

  - `"dreaming-2026-04-21"`

  - `"thinking-token-count-2026-05-13"`

  - `"server-side-fallback-2026-06-01"`

  - `"server-side-fallback-2026-07-01"`

  - `"fallback-credit-2026-06-01"`

  - `"fallback-credit-2026-07-01"`

  - `"agent-memory-2026-07-22"`

  - `"mid-conversation-tool-changes-2026-07-01"`

  - `"compact-2026-01-12"`

  - `"computer-use-2025-11-24"`

  - `"mcp-tunnels-2026-06-22"`

  - `"structured-outputs-2025-11-13"`

  - `"task-budgets-2026-03-13"`

  - `"thinking-display-updates-2026-08-18"`

  - `"mid-conversation-output-config-2026-07-01"`

  - `"thinking-binding-controls-2026-08-01"`

  - `"mid-conversation-system-clear-at-2026-08-21"`

  - `"compact-2026-09-04"`

  - `"inline-tools-2026-09-15"`

  - `"mcp-client-2026-09-15"`

  - `"ce-plugins-2026-09-01"`

  - `"spend-limit-reads-2026-09-26"`

  - `"telemetry-destinations-2026-08-11"`

  - `"webhooks-2026-10-07"`

  - `"admin-user-sign-out-2026-10-08"`

  - `"message-threads-2026-08-12"`

  - `"analytics-usage-cost-2026-08-24"`

  - `"experimental-claude-tag-2026-10-21"`

  - `"admin-ip-allowlist-2026-10-22"`

  - `"ce-claude-code-managed-settings-2026-10-06"`

  - `"ce-connectors-2026-09-16"`

  - `"ce-project-tags-2026-10-09"`

  - `"efs-2026-10-01"`

  - `"google-managed-data-controls-2026-09-01"`

  - `"mcp-client-2026-11-21"`

  - `"platform-efs-attestation-2026-11-05"`

  - `"resumption-2026-10-08"`

  - `"thinking-display-titles-2026-12-01"`

  - `"user-profiles-billing-2026-10-01"`

- `"anthropic-workspace-id": optional string`

  Optional header to select the Workspace for this request. The value is a Workspace ID (for example, `wrkspc_011CZkZaBF1tNoB5wlCeusgy`).

  Only needed for credentials that can act on more than one Workspace. Requests made with a credential that belongs to a specific Workspace may omit this header; if it is sent, it must match that Workspace.
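
One way to assemble these headers is sketched here, sending the Workspace and beta headers only when they have a value. The helper name `build_headers` is hypothetical, joining multiple betas with commas is an assumption, and the beta name in the call is picked from the list purely for illustration (this page does not state which beta, if any, the endpoint requires).

```bash
# Hypothetical helper: print one HTTP header per line.
# Usage: build_headers API_KEY WORKSPACE_ID [BETA...]  (pass "" to skip the Workspace header)
build_headers() {
  local api_key="$1" workspace_id="$2"
  shift 2
  printf 'Content-Type: application/json\n'
  printf 'anthropic-version: 2026-10-21\n'
  printf 'Authorization: Bearer %s\n' "$api_key"
  # Only needed for credentials that can act on more than one Workspace.
  if [ -n "$workspace_id" ]; then
    printf 'anthropic-workspace-id: %s\n' "$workspace_id"
  fi
  # Assumption: multiple betas go in one header, separated by commas.
  if [ "$#" -gt 0 ]; then
    local IFS=,
    printf 'anthropic-beta: %s\n' "$*"
  fi
}

# Placeholder key; the beta name is illustrative only.
build_headers "placeholder-key" "wrkspc_011CZkZaBF1tNoB5wlCeusgy" "user-profiles-2026-09-04"
```

With curl 7.55.0 or later, the output can be piped into `curl -H @-`, which reads one header per line from standard input.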

## Body parameters

- `action: BetaUserProfileAction`

  The action to be taken by the person who opens the URL.

  - `BetaUserProfileEnrollEndUserAction object`

    The end user that the profile represents enrolls in a program.

    - `type: "enroll_end_user"`

## Returns

- `BetaUserProfileActionURL object`

  A URL to give to the person who takes the requested action.

  - `type: "user_profile_action_url"`

    Object type. Always `user_profile_action_url`.

  - `expires_at: string`

    When the URL stops working, in RFC 3339 format.

    format: date-time

  - `url: string`

    The URL to give to the person who takes the action. Anyone who holds it can open it until `expires_at`, so share it only with that person.
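
Because the URL stops working at `expires_at`, a client may want to check that field before handing out a stored link. This is a minimal sketch with a hypothetical helper name, `is_action_url_live`. It assumes the timestamp is in UTC with a `Z` suffix, as in the sample response, and that the local clock is accurate.

```bash
# Hypothetical helper: exit 0 if expires_at is in the future, 1 if it has passed,
# and 2 if the timestamp is not in the assumed UTC ("Z") form.
is_action_url_live() {
  local expires now
  case "$1" in
    *Z) ;;  # Assumption: UTC timestamps; numeric offsets such as +02:00 are not handled.
    *)
      echo "expected a UTC timestamp ending in Z, got: $1" >&2
      return 2
      ;;
  esac
  # Keep the first 14 digits (YYYYMMDDHHMMSS), dropping any fractional seconds.
  expires=$(printf '%s\n' "$1" | tr -cd '0-9\n' | cut -c1-14)
  now=$(date -u +%Y%m%d%H%M%S)
  [ "$now" -lt "$expires" ]
}

if is_action_url_live "2026-03-15T10:15:00Z"; then
  echo "link is still valid"
else
  echo "link has expired; create a new one"
fi
```

Comparing fixed-width digit strings avoids the date-parsing flags that differ between GNU and BSD `date`.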

## Example

```bash
# Requires USER_PROFILE_ID (uprof_...) and ANTHROPIC_API_KEY to be set.
curl "https://api.anthropic.com/v1/user_profiles/$USER_PROFILE_ID/action_urls" \
    -H 'Content-Type: application/json' \
    -H 'anthropic-version: 2026-10-21' \
    -H "Authorization: Bearer $ANTHROPIC_API_KEY" \
    -d '{
          "action": {
            "type": "enroll_end_user"
          }
        }'
```

### Response (200)

```json
{
  "expires_at": "2026-03-15T10:15:00Z",
  "type": "user_profile_action_url",
  "url": "https://platform.claude.com/user-profiles/enrollment/M3J0bGJxZ2ppMnptbnB1"
}
```
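
To send the link on, a script needs to read the fields out of this response. The sketch below uses the sample response and a hypothetical helper, `json_string_field`. It assumes a flat object whose string values contain no escaped characters.

```bash
# Hypothetical helper: print the string value of key $1 from JSON on stdin.
# Assumption: flat object, unique keys, no escaped characters inside values.
json_string_field() {
  sed -n "s/.*\"$1\"[[:space:]]*:[[:space:]]*\"\([^\"]*\)\".*/\1/p"
}

# In practice, this would hold the output of the curl request.
response='{
  "expires_at": "2026-03-15T10:15:00Z",
  "type": "user_profile_action_url",
  "url": "https://platform.claude.com/user-profiles/enrollment/M3J0bGJxZ2ppMnptbnB1"
}'

object_type=$(printf '%s\n' "$response" | json_string_field type)
url=$(printf '%s\n' "$response" | json_string_field url)
expires_at=$(printf '%s\n' "$response" | json_string_field expires_at)

# Use the link only if the response is the expected object type.
if [ "$object_type" = "user_profile_action_url" ]; then
  printf 'Send %s (valid until %s)\n' "$url" "$expires_at"
fi
```

Where `jq` is available, `jq -r .url` is the more robust choice because it parses JSON fully.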

## Example (Google Cloud, Anthropic managed)

```bash
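# Requires ANTHROPIC_GOOGLE_CLOUD_PROJECT, USER_PROFILE_ID (uprof_...), and gcloud application default credentials.
curl "https://claude.googleapis.com/v1/projects/$ANTHROPIC_GOOGLE_CLOUD_PROJECT/locations/global/claudeOrganization/invoke/v1/user_profiles/$USER_PROFILE_ID/action_urls" \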
    -H 'Content-Type: application/json' \
    -H 'anthropic-version: 2026-10-21' \
    -H "Authorization: Bearer $(gcloud auth application-default print-access-token)" \
    -d '{
          "action": {
            "type": "enroll_end_user"
          }
        }'
```