---
title: Create Agent (Amazon Bedrock)
url: https://platform.claude.com/docs/en/api/beta/bedrock/agents/create
---

# Create Agent (Amazon Bedrock)

**POST** `/anthropic/v1/agents`

Creates an agent on Amazon Bedrock.

## Headers

- `"anthropic-version": optional string`

  The version of the Claude API you want to use.

  Read more about versioning and our version history [here](https://platform.claude.com/docs/en/api/versioning?sdk=http).

- `"anthropic-beta": optional array of AnthropicBeta`

  This endpoint is in beta: requests must send `managed-agents-2026-04-01` in this header.

  - `string`

  - `"computer-use-2024-10-22"`

  - `"computer-use-2025-01-24"`

  - `"output-128k-2025-02-19"`

  - `"mcp-client-2025-04-04"`

  - `"mcp-client-2025-11-20"`

  - `"dev-full-thinking-2025-05-14"`

  - `"interleaved-thinking-2025-05-14"`

  - `"code-execution-2025-05-22"`

  - `"context-1m-2025-08-07"`

  - `"context-management-2025-06-27"`

  - `"model-context-window-exceeded-2025-08-26"`

  - `"fast-mode-2026-02-01"`

  - `"output-300k-2026-03-24"`

  - `"user-profiles-2026-03-24"`

  - `"user-profiles-2026-08-18"`

  - `"user-profiles-2026-09-04"`

  - `"advisor-tool-2026-03-01"`

  - `"managed-agents-2026-04-01"`

  - `"dreaming-2026-04-21"`

  - `"thinking-token-count-2026-05-13"`

  - `"server-side-fallback-2026-06-01"`

  - `"server-side-fallback-2026-07-01"`

  - `"fallback-credit-2026-06-01"`

  - `"fallback-credit-2026-07-01"`

  - `"agent-memory-2026-07-22"`

  - `"mid-conversation-tool-changes-2026-07-01"`

  - `"compact-2026-01-12"`

  - `"computer-use-2025-11-24"`

  - `"mcp-tunnels-2026-06-22"`

  - `"structured-outputs-2025-11-13"`

  - `"task-budgets-2026-03-13"`

  - `"thinking-display-updates-2026-08-18"`

  - `"mid-conversation-output-config-2026-07-01"`

  - `"thinking-binding-controls-2026-08-01"`

  - `"mid-conversation-system-clear-at-2026-08-21"`

  - `"compact-2026-09-04"`

  - `"inline-tools-2026-09-15"`

  - `"mcp-client-2026-09-15"`

  - `"ce-plugins-2026-09-01"`

  - `"spend-limit-reads-2026-09-26"`

  - `"telemetry-destinations-2026-08-11"`

  - `"webhooks-2026-10-07"`

  - `"admin-user-sign-out-2026-10-08"`

  - `"message-threads-2026-08-12"`

  - `"analytics-usage-cost-2026-08-24"`

  - `"experimental-claude-tag-2026-10-21"`

  - `"admin-ip-allowlist-2026-10-22"`

  - `"ce-claude-code-managed-settings-2026-10-06"`

  - `"ce-connectors-2026-09-16"`

  - `"ce-project-tags-2026-10-09"`

  - `"efs-2026-10-01"`

  - `"google-managed-data-controls-2026-09-01"`

  - `"mcp-client-2026-11-21"`

  - `"platform-efs-attestation-2026-11-05"`

  - `"resumption-2026-10-08"`

  - `"thinking-display-titles-2026-12-01"`

  - `"user-profiles-billing-2026-10-01"`
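
These headers can be attached to a request roughly as follows. This is a minimal sketch that builds the request without authenticating or sending it. The Region value and the `build_create_agent_request` helper are for illustration.

```python
import json
import urllib.request

# Example Region; use your own.
AWS_REGION = "us-east-1"
BASE_URL = f"https://bedrock.{AWS_REGION}.amazonaws.com"
REQUIRED_BETA = "managed-agents-2026-04-01"


def build_create_agent_request(body, extra_betas=()):
    """Hypothetical helper: build, but do not authenticate or send, the request."""
    # Keep the required beta first and drop duplicates, preserving order.
    betas = list(dict.fromkeys([REQUIRED_BETA, *extra_betas]))
    return urllib.request.Request(
        f"{BASE_URL}/anthropic/v1/agents",
        data=json.dumps(body).encode("utf-8"),
        headers={
            "content-type": "application/json",
            "anthropic-version": "2026-10-21",
            # Multiple betas are joined with commas.
            "anthropic-beta": ",".join(betas),
        },
        method="POST",
    )
```

Adding the required beta inside the helper means a caller that passes other betas cannot drop it by accident.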

## Body parameters

- `execution_identity: BetaManagedAgentsBedrockExecutionIdentityParams`

  The IAM role in your account that a session of this agent can take when its create-session request names no role (see `execution_identity` on create session). Send it as an object: `{"type": "aws_role", "role_arn": "<role ARN>"}`.

  This field is required: Amazon Bedrock refuses a create-agent request that names no role, or an empty one, with a 400 error. Only a caller signed in as an IAM role can send a role, so only such a caller can create an agent.

  This field does not limit the roles of the agent's sessions, because a create-session request can name another role. It is also not the execution role of the session's sandbox.

  - `BetaManagedAgentsAWSRoleExecutionIdentityParams object`

    An AWS IAM role principal.

    - `type: "aws_role"`

    - `role_arn: string`

      The IAM role's ARN, e.g. `arn:aws:iam::123456789012:role/my-agent-runner`. Maximum 2048 characters.

      maxLength: 2048, pattern: `^arn:aws(-[a-z]+)*:iam::[0-9]{12}:role/[\w+=,.@/-]+$`

- `model: string or BetaManagedAgentsBedrockModelConfigParams`

  Model identifier. Amazon Bedrock takes an inference profile ID, such as `us.anthropic.claude-sonnet-5-5`, sent as a string or as `id` in an object. The ID's prefix, such as `us.`, `eu.`, or `global.`, decides where the model runs. Amazon Bedrock refuses the following with a 400 error: a Claude model name (`claude-sonnet-5-5`), an ID with no geography prefix (`anthropic.claude-sonnet-5-5`), and an inference profile ARN.

  - `string`

  - `BetaManagedAgentsBedrockModelConfigParams object`

    An object that provides additional control over how the model is used.

    - `id: string`

      The inference profile ID of the model, such as `us.anthropic.claude-sonnet-5-5`.

      minLength: 1, maxLength: 256

    - `effort: optional "low" or "medium" or "high" or 2 more or BetaManagedAgentsEffortLow or BetaManagedAgentsEffortMedium or 3 more or null`

      How hard Claude works on each inference call. Accepts a bare level string (`"high"`) or `{"type": "high"}`. When omitted, the model's default level applies, if the model has one. An agent update that omits it and sends the stored model ID keeps the stored level, if the model still accepts that level.

      - `"low"`

        Low effort. Favors latency over reasoning depth.

      - `"medium"`

        Medium effort. Balances latency and reasoning depth.

      - `"high"`

        High effort. Favors reasoning depth.

      - `"xhigh"`

        Extra-high effort. Not all models accept this level.

      - `"max"`

        Maximum effort. Favors reasoning depth over latency.

      - `BetaManagedAgentsEffortLow object`

        Low effort. Favors latency over reasoning depth.

        - `type: "low"`

      - `BetaManagedAgentsEffortMedium object`

        Medium effort. Balances latency and reasoning depth.

        - `type: "medium"`

      - `BetaManagedAgentsEffortHigh object`

        High effort. Favors reasoning depth.

        - `type: "high"`

      - `BetaManagedAgentsEffortXHigh object`

        Extra-high effort. Not all models accept this level.

        - `type: "xhigh"`

      - `BetaManagedAgentsEffortMax object`

        Maximum effort. Favors reasoning depth over latency.

        - `type: "max"`

- `name: string`

  Human-readable name for the agent.

  minLength: 1, maxLength: 256

- `description: optional string or null`

  Description of what the agent does.

  maxLength: 2048

- `mcp_servers: optional array of BetaManagedAgentsGatewayMCPServerParams or null`

  MCP servers this agent connects to. Maximum 20. Names must be unique within the array. Every server must be referenced by an `mcp_toolset` in `tools`; unreferenced servers are rejected. Null is treated as an empty array.

  - `BetaManagedAgentsAWSAgentCoreGatewayMCPServerParams object`

    MCP server connection through an Amazon Bedrock AgentCore gateway.

    - `type: "aws_agentcore_gateway"`

    - `gateway_arn: string`

      ARN of the gateway. Each of an agent's servers must name a different gateway.

      minLength: 1, maxLength: 2048, pattern: `^arn:aws:bedrock-agentcore:[a-z]{2}(-[a-z]+)+-[0-9]:[0-9]{12}:gateway/([0-9a-z]-?){1,48}-[0-9a-z]{10}$`

    - `name: string`

      Unique name for this server, referenced by `mcp_toolset` configurations. 1-255 characters.

      minLength: 1, maxLength: 255

- `metadata: optional map[string]`

  Arbitrary key-value metadata. Maximum 16 pairs, with keys up to 64 characters and values up to 512 characters.

- `multiagent: optional BetaManagedAgentsBedrockMultiagentParams or null`

  Multiagent orchestration configuration. Amazon Bedrock supports only the `coordinator` type: a request with any other type fails with a 400 error.

  - `BetaManagedAgentsBedrockMultiagentCoordinatorParams object`

    A coordinator topology: the session's primary thread orchestrates work by spawning session threads, each running an agent drawn from the `agents` roster.

    - `type: "coordinator"`

    - `agents: array of BetaManagedAgentsBedrockMultiagentRosterEntryParams`

      Agents the coordinator may spawn as session threads. 1–20 entries. Each entry is an agent ID string, a versioned reference (`{"type": "agent", "id": "<agent ID>", "version": <number>}`), or `{"type": "self"}` to allow recursive self-invocation.

      Entries must reference distinct agents (after resolving `self` and string forms), with at most one `self`. No two entries can name agents whose names match, ignoring letter case. Referenced agents must exist, must not be archived, and must not themselves have `multiagent` set (depth limit 1).

      - `string`

      - `BetaManagedAgentsAgentParams object`

        Specification for an agent. Provide a specific `version`, or use the short form `agent="agent_id"` for the most recent version.

        - `type: "agent"`

        - `id: string`

          The `agent` ID.

          minLength: 1, maxLength: 128

        - `version: optional number`

          The specific `agent` version to use. Omit to use the latest version. Must be at least 1 if specified.

          format: int32

      - `BetaManagedAgentsMultiagentSelfParams object`

        Sentinel roster entry meaning "the agent that owns this configuration". Resolved server-side to a concrete agent reference.

        - `type: "self"`

- `skills: optional array of BetaManagedAgentsSandboxSkillParams or null`

  Folders of skills available to the agent. Maximum 20. Null is treated as an empty array.

  - `BetaManagedAgentsSandboxPathSkillParams object`

    A folder in the session's sandbox that contains skills. The session's agent must have the `read` tool enabled.

    - `type: "sandbox_path"`

    - `path: string`

      Absolute path of the folder. Up to 1024 printable ASCII characters, with no `..` segment and no template variable. Cannot be `/mnt/memory` or anything under it, because sessions write there.

      minLength: 1, maxLength: 1024, pattern: `^/[\x20-\x7E]*$`

  - `BetaManagedAgentsS3MountSkillParams object`

    An S3 folder that contains skills. It is mounted read-only at `mount_path` each time the session's sandbox starts. If S3 folders and files are not turned on for your account, any request that names this entry fails with a 400 error; ask your AWS contact.

    The session's `environment_id` must name an AgentCore Runtime on platform version V2, or an endpoint of one, and that runtime's image must be able to mount S3 folders (the Claude Managed Agents for Amazon Bedrock guide shows how to build one). Otherwise, the create-session request fails with a 400 error, or every start of the sandbox fails with `s3_mount_error`.

    The session's agent must have the `read` tool enabled. The sandbox's execution role, which is not the role in `execution_identity`, must be able to list and read the folder.

    - `type: "s3_mount"`

    - `mount_path: string`

      Where the folder is mounted in the sandbox: a path under `/mnt/` made of letters, digits, `.`, `_`, `-`, and `/`, with no empty, `.`, or `..` segment and no trailing `/`. Up to 1024 characters in total and up to 255 characters per segment. A segment is the text between two `/` characters, or the text after the last `/`. Cannot be `/mnt/workspace`, `/mnt/memory`, or anything under either.

      maxLength: 1024, pattern: `^/mnt(/[A-Za-z0-9._-]+)+$`

    - `region: string`

      AWS Region of the bucket, such as `us-east-1`.

      minLength: 1, maxLength: 32, pattern: `^[a-z]{2}(-[a-z]+)+-[0-9]+$`

    - `s3_uri: string`

      The S3 folder, as `s3://bucket/folder/` with one or more folder names. The bucket must be a general purpose bucket, identified by its name rather than an access point alias. A folder name can be the template variable `{session_id}`. Send it literally: the service replaces it with each session's own ID when that session is created. Up to 1024 characters, measured with any `{session_id}` filled in.

      maxLength: 1024, pattern: `^s3://[a-z0-9][a-z0-9.-]{1,61}[a-z0-9](/(\{session_id\}|[A-Za-z0-9][A-Za-z0-9._-]{0,254}))+/?$`

- `system: optional string or null`

  System prompt for the agent.

  maxLength: 100000

- `tools: optional array of BetaManagedAgentsBedrockAgentToolParams or null`

  Tool configurations available to the agent. Maximum 256. Null is treated as an empty array. `web_fetch` and `web_search` are not supported on Amazon Bedrock: a `configs` entry that names either fails with a 400 error.

  - `BetaManagedAgentsAgentToolset20260401Params object`

    Configuration for built-in agent tools. Use this to enable or disable groups of tools available to the agent.

    - `type: "agent_toolset_20260401"`

    - `configs: optional array of BetaManagedAgentsAgentToolConfigParams`

      Per-tool configuration overrides.

      - `BetaManagedAgentsBashToolConfigParams object`

        Configuration override for the bash tool.

        - `type: optional "bash"`

        - `name: "bash"`

          Must be "bash".

        - `enabled: optional boolean or null`

          Whether this tool is enabled and available to Claude. Overrides the `default_config` setting.

        - `permission_policy: optional BetaManagedAgentsAlwaysAllowPolicy or BetaManagedAgentsAlwaysAskPolicy or BetaManagedAgentsAutoPolicy or null`

          Permission policy for this tool. Controls whether tool calls are auto-approved or require confirmation.

          - `BetaManagedAgentsAlwaysAllowPolicy object`

            Tool calls are automatically approved without user confirmation.

            - `type: "always_allow"`

          - `BetaManagedAgentsAlwaysAskPolicy object`

            Tool calls require user confirmation before execution.

            - `type: "always_ask"`

          - `BetaManagedAgentsAutoPolicy object`

            The server evaluates each tool call individually, based on the tool, its input, and the session content so far. It allows calls it judges safe and denies calls it judges high-risk. If the server cannot reach a judgment, it asks for confirmation; for some causes, such as the organization running out of credits or reaching a spend limit, it denies the call instead.

            - `type: "auto"`

      - `BetaManagedAgentsEditToolConfigParams object`

        Configuration override for the edit tool.

        - `type: optional "edit"`

        - `name: "edit"`

          Must be "edit".

        - `enabled: optional boolean or null`

          Whether this tool is enabled and available to Claude. Overrides the `default_config` setting.

        - `permission_policy: optional BetaManagedAgentsAlwaysAllowPolicy or BetaManagedAgentsAlwaysAskPolicy or BetaManagedAgentsAutoPolicy or null`

          Permission policy for this tool. Controls whether tool calls are auto-approved or require confirmation.

          - `BetaManagedAgentsAlwaysAllowPolicy object`

            Tool calls are automatically approved without user confirmation.

          - `BetaManagedAgentsAlwaysAskPolicy object`

            Tool calls require user confirmation before execution.

          - `BetaManagedAgentsAutoPolicy object`

            The server evaluates each tool call individually, based on the tool, its input, and the session content so far. It allows calls it judges safe and denies calls it judges high-risk. If the server cannot reach a judgment, it asks for confirmation; for some causes, such as the organization running out of credits or reaching a spend limit, it denies the call instead.

      - `BetaManagedAgentsReadToolConfigParams object`

        Configuration override for the read tool.

        - `type: optional "read"`

        - `name: "read"`

          Must be "read".

        - `enabled: optional boolean or null`

          Whether this tool is enabled and available to Claude. Overrides the `default_config` setting.

        - `permission_policy: optional BetaManagedAgentsAlwaysAllowPolicy or BetaManagedAgentsAlwaysAskPolicy or BetaManagedAgentsAutoPolicy or null`

          Permission policy for this tool. Controls whether tool calls are auto-approved or require confirmation.

          - `BetaManagedAgentsAlwaysAllowPolicy object`

            Tool calls are automatically approved without user confirmation.

          - `BetaManagedAgentsAlwaysAskPolicy object`

            Tool calls require user confirmation before execution.

          - `BetaManagedAgentsAutoPolicy object`

            The server evaluates each tool call individually, based on the tool, its input, and the session content so far. It allows calls it judges safe and denies calls it judges high-risk. If the server cannot reach a judgment, it asks for confirmation; for some causes, such as the organization running out of credits or reaching a spend limit, it denies the call instead.

      - `BetaManagedAgentsWriteToolConfigParams object`

        Configuration override for the write tool.

        - `type: optional "write"`

        - `name: "write"`

          Must be "write".

        - `enabled: optional boolean or null`

          Whether this tool is enabled and available to Claude. Overrides the `default_config` setting.

        - `permission_policy: optional BetaManagedAgentsAlwaysAllowPolicy or BetaManagedAgentsAlwaysAskPolicy or BetaManagedAgentsAutoPolicy or null`

          Permission policy for this tool. Controls whether tool calls are auto-approved or require confirmation.

          - `BetaManagedAgentsAlwaysAllowPolicy object`

            Tool calls are automatically approved without user confirmation.

          - `BetaManagedAgentsAlwaysAskPolicy object`

            Tool calls require user confirmation before execution.

          - `BetaManagedAgentsAutoPolicy object`

            The server evaluates each tool call individually, based on the tool, its input, and the session content so far. It allows calls it judges safe and denies calls it judges high-risk. If the server cannot reach a judgment, it asks for confirmation; for some causes, such as the organization running out of credits or reaching a spend limit, it denies the call instead.

      - `BetaManagedAgentsGlobToolConfigParams object`

        Configuration override for the glob tool.

        - `type: optional "glob"`

        - `name: "glob"`

          Must be "glob".

        - `enabled: optional boolean or null`

          Whether this tool is enabled and available to Claude. Overrides the `default_config` setting.

        - `permission_policy: optional BetaManagedAgentsAlwaysAllowPolicy or BetaManagedAgentsAlwaysAskPolicy or BetaManagedAgentsAutoPolicy or null`

          Permission policy for this tool. Controls whether tool calls are auto-approved or require confirmation.

          - `BetaManagedAgentsAlwaysAllowPolicy object`

            Tool calls are automatically approved without user confirmation.

          - `BetaManagedAgentsAlwaysAskPolicy object`

            Tool calls require user confirmation before execution.

          - `BetaManagedAgentsAutoPolicy object`

            The server evaluates each tool call individually, based on the tool, its input, and the session content so far. It allows calls it judges safe and denies calls it judges high-risk. If the server cannot reach a judgment, it asks for confirmation; for some causes, such as the organization running out of credits or reaching a spend limit, it denies the call instead.

      - `BetaManagedAgentsGrepToolConfigParams object`

        Configuration override for the grep tool.

        - `type: optional "grep"`

        - `name: "grep"`

          Must be "grep".

        - `enabled: optional boolean or null`

          Whether this tool is enabled and available to Claude. Overrides the `default_config` setting.

        - `permission_policy: optional BetaManagedAgentsAlwaysAllowPolicy or BetaManagedAgentsAlwaysAskPolicy or BetaManagedAgentsAutoPolicy or null`

          Permission policy for this tool. Controls whether tool calls are auto-approved or require confirmation.

          - `BetaManagedAgentsAlwaysAllowPolicy object`

            Tool calls are automatically approved without user confirmation.

          - `BetaManagedAgentsAlwaysAskPolicy object`

            Tool calls require user confirmation before execution.

          - `BetaManagedAgentsAutoPolicy object`

            The server evaluates each tool call individually, based on the tool, its input, and the session content so far. It allows calls it judges safe and denies calls it judges high-risk. If the server cannot reach a judgment, it asks for confirmation; for some causes, such as the organization running out of credits or reaching a spend limit, it denies the call instead.

      - `BetaManagedAgentsWebFetchToolConfigParams object`

        Configuration override for the web_fetch tool.

        - `type: optional "web_fetch"`

        - `name: "web_fetch"`

          Must be "web_fetch".

        - `allowed_domains: optional array of string`

          Only fetch URLs whose host is one of these domains or a subdomain of one. Each entry is a plain hostname like `docs.example.com` (no scheme, port, or path). At most 64 entries; an empty list is rejected (omit the field instead). Cannot be combined with `blocked_domains`.

        - `blocked_domains: optional array of string`

          Never fetch URLs whose host is one of these domains or a subdomain of one. Each entry is a plain hostname like `ads.example.com` (no scheme, port, or path). At most 64 entries; an empty list is rejected (omit the field instead). Cannot be combined with `allowed_domains`.

        - `enabled: optional boolean or null`

          Whether this tool is enabled and available to Claude. Overrides the `default_config` setting.

        - `max_content_tokens: optional number or null`

          Maximum number of tokens of fetched text content to include in context per call. Does not apply to binary content such as PDFs.

          format: int32

        - `permission_policy: optional BetaManagedAgentsAlwaysAllowPolicy or BetaManagedAgentsAlwaysAskPolicy or BetaManagedAgentsAutoPolicy or null`

          Permission policy for this tool. Controls whether tool calls are auto-approved or require confirmation.

          - `BetaManagedAgentsAlwaysAllowPolicy object`

            Tool calls are automatically approved without user confirmation.

          - `BetaManagedAgentsAlwaysAskPolicy object`

            Tool calls require user confirmation before execution.

          - `BetaManagedAgentsAutoPolicy object`

            The server evaluates each tool call individually, based on the tool, its input, and the session content so far. It allows calls it judges safe and denies calls it judges high-risk. If the server cannot reach a judgment, it asks for confirmation; for some causes, such as the organization running out of credits or reaching a spend limit, it denies the call instead.

        - `url_sources: optional BetaManagedAgentsWebFetchURLSourcesParams or null`

          Which sources contribute URLs the tool may fetch. Omit to allow every source.

          - `client_tool_results: optional BetaManagedAgentsWebFetchURLSourceToolFilterParams or null`

            Which custom tools' results contribute URLs that may be fetched: `"all"` (the default), `"none"`, or an `only` or `except` list. Each name in a list must be a custom tool in the same `tools` array.

            - `BetaManagedAgentsWebFetchURLSourceShorthand = "all" or "none"`

              String form of a `url_sources` value that has no field other than its type: `"all"` means `{"type": "all"}` and `"none"` means `{"type": "none"}`.

              - `"all"`

              - `"none"`

            - `BetaManagedAgentsWebFetchURLSourceToolFilter = BetaManagedAgentsWebFetchURLSourceAll or BetaManagedAgentsWebFetchURLSourceNone or BetaManagedAgentsWebFetchURLSourceOnly or BetaManagedAgentsWebFetchURLSourceExcept`

              Which tools' results contribute URLs that may be fetched.

              - `BetaManagedAgentsWebFetchURLSourceAll object`

                Every URL from this source may be fetched. This is the default.

                - `type: "all"`

              - `BetaManagedAgentsWebFetchURLSourceNone object`

                This source contributes no URLs that may be fetched.

                - `type: "none"`

              - `BetaManagedAgentsWebFetchURLSourceOnly object`

                Only the named tools' results contribute URLs that may be fetched.

                - `type: "only"`

                - `tools: array of BetaManagedAgentsWebFetchURLSourceToolReference`

                  The tools whose results contribute. Between 1 and 128 entries, each with a different name. An empty list is rejected; use "none" to allow no tool's results.

                  - `type: "tool_reference"`

                    Must be "tool_reference".

                  - `name: string`

                    Name of the tool. The comparison is exact and case-sensitive.

                    minLength: 1, maxLength: 128

              - `BetaManagedAgentsWebFetchURLSourceExcept object`

                Every tool's results contribute URLs that may be fetched, except the named tools' results.

                - `type: "except"`

                - `tools: array of BetaManagedAgentsWebFetchURLSourceToolReference`

                  The tools whose results do not contribute. Between 1 and 128 entries, each with a different name. An empty list is rejected; use "all" to include every tool's results.

                  - `type: "tool_reference"`

                    Must be "tool_reference".

                  - `name: string`

                    Name of the tool. The comparison is exact and case-sensitive.

                    minLength: 1, maxLength: 128

          - `server_tool_results: optional BetaManagedAgentsWebFetchURLSourceToolFilterParams or null`

            Which of the `web_search` and `web_fetch` tools' results contribute URLs that may be fetched: `"all"` (the default), `"none"`, or an `only` or `except` list. Each name in a list must be `"web_search"` or `"web_fetch"`.

          - `user_input: optional BetaManagedAgentsWebFetchURLSourceUserInputParams or null`

            Whether URLs in the text of user messages may be fetched: "all" (the default) or "none".

            - `BetaManagedAgentsWebFetchURLSourceShorthand = "all" or "none"`

              String form of a `url_sources` value that has no field other than its type: `"all"` means `{"type": "all"}` and `"none"` means `{"type": "none"}`.

            - `BetaManagedAgentsWebFetchURLSourceUserInput = BetaManagedAgentsWebFetchURLSourceAll or BetaManagedAgentsWebFetchURLSourceNone`

              Whether URLs in the text of user messages may be fetched.

              - `BetaManagedAgentsWebFetchURLSourceAll object`

                Every URL from this source may be fetched. This is the default.

              - `BetaManagedAgentsWebFetchURLSourceNone object`

                This source contributes no URLs that may be fetched.

      - `BetaManagedAgentsWebSearchToolConfigParams object`

        Configuration override for the web_search tool.

        - `type: optional "web_search"`

        - `name: "web_search"`

          Must be "web_search".

        - `allowed_domains: optional array of string`

          Only return search results whose host is one of these domains or a subdomain of one. Each entry is a plain hostname like `docs.example.com` (no scheme or port; an optional path suffix is accepted). At most 64 entries; an empty list is rejected (omit the field instead). Cannot be combined with `blocked_domains`.

        - `blocked_domains: optional array of string`

          Never return search results whose host is one of these domains or a subdomain of one. Each entry is a plain hostname like `ads.example.com` (no scheme or port; an optional path suffix is accepted). At most 64 entries; an empty list is rejected (omit the field instead). Cannot be combined with `allowed_domains`.

        - `enabled: optional boolean or null`

          Whether this tool is enabled and available to Claude. Overrides the `default_config` setting.

        - `permission_policy: optional BetaManagedAgentsAlwaysAllowPolicy or BetaManagedAgentsAlwaysAskPolicy or BetaManagedAgentsAutoPolicy or null`

          Permission policy for this tool. Controls whether tool calls are auto-approved or require confirmation.

          - `BetaManagedAgentsAlwaysAllowPolicy object`

            Tool calls are automatically approved without user confirmation.

          - `BetaManagedAgentsAlwaysAskPolicy object`

            Tool calls require user confirmation before execution.

          - `BetaManagedAgentsAutoPolicy object`

            The server evaluates each tool call individually, based on the tool, its input, and the session content so far. It allows calls it judges safe and denies calls it judges high-risk. If the server cannot reach a judgment, it asks for confirmation; for some causes, such as the organization running out of credits or reaching a spend limit, it denies the call instead.

        - `user_location: optional BetaManagedAgentsUserLocation or null`

          Approximate user location for search result localization.

          - `type: "approximate"`

            Location precision. Only "approximate" is supported.

          - `city: optional string or null`

            City name.

            minLength: 1, maxLength: 255

          - `country: optional string or null`

            Two-letter ISO 3166-1 country code, uppercase.

            pattern: `^[A-Z]{2}$`

          - `region: optional string or null`

            Region or state name.

            minLength: 1, maxLength: 255

          - `timezone: optional string or null`

            IANA timezone identifier, e.g. "America/Los_Angeles".

            minLength: 1, maxLength: 255

    - `default_config: optional BetaManagedAgentsAgentToolsetDefaultConfigParams or null`

      Default configuration applied to all tools in this set.

      - `enabled: optional boolean or null`

        Whether tools are enabled and available to Claude by default. Defaults to true if not specified.

      - `permission_policy: optional BetaManagedAgentsAlwaysAllowPolicy or BetaManagedAgentsAlwaysAskPolicy or BetaManagedAgentsAutoPolicy or null`

        Default permission policy for tools. Controls whether tool calls are auto-approved or require confirmation.

        - `BetaManagedAgentsAlwaysAllowPolicy object`

          Tool calls are automatically approved without user confirmation.

        - `BetaManagedAgentsAlwaysAskPolicy object`

          Tool calls require user confirmation before execution.

        - `BetaManagedAgentsAutoPolicy object`

          The server evaluates each tool call individually, based on the tool, its input, and the session content so far. It allows calls it judges safe and denies calls it judges high-risk. If the server cannot reach a judgment, it asks for confirmation; for some causes, such as the organization running out of credits or reaching a spend limit, it denies the call instead.

  - `BetaManagedAgentsMCPToolsetParams object`

    Configuration for tools from an MCP server defined in `mcp_servers`.

    - `type: "mcp_toolset"`

    - `mcp_server_name: string`

      Name of the MCP server. Must match a server name from the `mcp_servers` array. 1-255 characters.

      minLength: 1, maxLength: 255

    - `configs: optional array of BetaManagedAgentsMCPToolConfigParams`

      Per-tool configuration overrides.

      - `name: string`

        Name of the MCP tool to configure. 1-128 characters.

        minLength: 1, maxLength: 128

      - `enabled: optional boolean or null`

        Whether this tool is enabled. Overrides the `default_config` setting.

      - `permission_policy: optional BetaManagedAgentsAlwaysAllowPolicy or BetaManagedAgentsAlwaysAskPolicy or BetaManagedAgentsAutoPolicy or null`

        Permission policy for this tool. Overrides the `default_config` setting.

        - `BetaManagedAgentsAlwaysAllowPolicy object`

          Tool calls are automatically approved without user confirmation.

        - `BetaManagedAgentsAlwaysAskPolicy object`

          Tool calls require user confirmation before execution.

        - `BetaManagedAgentsAutoPolicy object`

          The server decides each tool call individually. Based on the tool, its input, and the session content so far, it judges whether the call is safe to execute or high-risk: a safe call evaluates to allow, and a high-risk call evaluates to deny. A call the server cannot judge evaluates to ask or, for some causes, to deny, for example when the organization is out of credits or has reached a spend limit.

    - `default_config: optional BetaManagedAgentsMCPToolsetDefaultConfigParams or null`

      Default configuration for all tools from this server.

      - `enabled: optional boolean or null`

        Whether tools are enabled by default. Defaults to true if not specified.

      - `permission_policy: optional BetaManagedAgentsAlwaysAllowPolicy or BetaManagedAgentsAlwaysAskPolicy or BetaManagedAgentsAutoPolicy or null`

        Default permission policy for tools from this server.

        - `BetaManagedAgentsAlwaysAllowPolicy object`

          Tool calls are automatically approved without user confirmation.

        - `BetaManagedAgentsAlwaysAskPolicy object`

          Tool calls require user confirmation before execution.

        - `BetaManagedAgentsAutoPolicy object`

          The server decides each tool call individually. Based on the tool, its input, and the session content so far, it judges whether the call is safe to execute or high-risk: a safe call evaluates to allow, and a high-risk call evaluates to deny. A call the server cannot judge evaluates to ask or, for some causes, to deny, for example when the organization is out of credits or has reached a spend limit.

  - `BetaManagedAgentsCustomToolParams object`

    A custom tool that the API client, rather than the agent, runs. Calls reach the client as `agent.custom_tool_use` events, and each event says what the client does next. The tool's `permission_policy` sets how the server decides each call: it allows the call (`always_allow`), asks for a `user.tool_confirmation` first (`always_ask`), or judges each call individually and can allow it, ask for confirmation, or deny it (`auto`).

    - `type: "custom"`

    - `description: string`

      Description of what the tool does, shown to the agent to help it decide when to use the tool.

      minLength: 1

    - `input_schema: BetaManagedAgentsCustomToolInputSchema`

      JSON Schema defining the expected input parameters for the tool.

      - `type: "object"`

      - `properties: optional map[unknown] or null`

      - `required: optional array of string or null`

    - `name: string`

      Unique name for the tool. 1-128 characters; letters, digits, underscores, and hyphens.

      minLength: 1, maxLength: 128, pattern: ^[a-zA-Z0-9_-]{1,128}$

    - `permission_policy: optional BetaManagedAgentsAlwaysAllowPolicy or BetaManagedAgentsAlwaysAskPolicy or BetaManagedAgentsAutoPolicy or null`

      Permission policy for this tool, evaluated by the server for each call. Defaults to `always_allow`. The decision is in `evaluated_permission` on the call's `agent.custom_tool_use` event.

      On allow, the client runs the tool and sends `user.custom_tool_result`.

      On ask, the client first answers with `user.tool_confirmation` naming the event ID. If it allowed the call, it then runs the tool and sends `user.custom_tool_result` for the same ID.

      On deny, the client does not run the tool. The server closes the call with an error result itself, any result the client sends for that ID has no effect, and the agent continues.

      - `BetaManagedAgentsAlwaysAllowPolicy object`

        Tool calls are automatically approved without user confirmation.

      - `BetaManagedAgentsAlwaysAskPolicy object`

        Tool calls require user confirmation before execution.

      - `BetaManagedAgentsAutoPolicy object`

        The server decides each tool call individually. Based on the tool, its input, and the session content so far, it judges whether the call is safe to execute or high-risk: a safe call evaluates to allow, and a high-risk call evaluates to deny. A call the server cannot judge evaluates to ask or, for some causes, to deny, for example when the organization is out of credits or has reached a spend limit.

  - `BetaManagedAgentsMemoryToolset20261030Params object`

    Gives an agent the memory tools, through which it reads and writes the memory stores attached to its session. An entry with `type` alone enables every memory tool with `always_allow`.

    A thread is offered a memory tool only if its own agent's entry enables the tool and the session has a `memory_store` resource. A tool that writes also needs a store attached as `read_write`.

    - `type: "memory_toolset_20261030"`

    - `configs: optional array of BetaManagedAgentsMemoryToolConfigParams or null`

      Per-tool configuration overrides. Null is treated as an empty array.

      - `type: optional BetaManagedAgentsMemoryToolName`

        Optional. Must equal `name`.

        - `"memory_list"`

        - `"memory_read"`

        - `"memory_search"`

        - `"memory_write"`

        - `"memory_str_replace"`

        - `"memory_append"`

        - `"memory_delete"`

      - `name: BetaManagedAgentsMemoryToolName`

        The memory tool this entry configures. At most one entry per tool.

      - `enabled: optional boolean or null`

        Whether this tool is enabled and available to Claude. Overrides the `default_config` setting.

      - `permission_policy: optional BetaManagedAgentsAlwaysAllowPolicy or BetaManagedAgentsAlwaysAskPolicy or BetaManagedAgentsAutoPolicy or null`

        Permission policy for this tool. Overrides the `default_config` setting.

        - `BetaManagedAgentsAlwaysAllowPolicy object`

          Tool calls are automatically approved without user confirmation.

        - `BetaManagedAgentsAlwaysAskPolicy object`

          Tool calls require user confirmation before execution.

        - `BetaManagedAgentsAutoPolicy object`

          The server decides each tool call individually. Based on the tool, its input, and the session content so far, it judges whether the call is safe to execute or high-risk: a safe call evaluates to allow, and a high-risk call evaluates to deny. A call the server cannot judge evaluates to ask or, for some causes, to deny, for example when the organization is out of credits or has reached a spend limit.

    - `default_config: optional BetaManagedAgentsAgentToolsetDefaultConfigParams or null`

      Default configuration applied to all tools in this set. Defaults: `enabled` true, `permission_policy` `always_allow`.
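
The way `configs` overrides `default_config` in an `mcp_toolset` entry can be sketched as a per-field lookup. This is a minimal client-side illustration, not the server's logic. The server name, the tool names, and the `effective_config` helper are hypothetical. A field set in a `configs` entry overrides the `default_config` setting, and policies use the `{"type": ...}` shape.

```python
# Hypothetical entry for the tools array; server and tool names are made up.
mcp_toolset = {
    "type": "mcp_toolset",
    "mcp_server_name": "issue-tracker",  # must match a name in mcp_servers
    "default_config": {
        "enabled": True,
        "permission_policy": {"type": "always_ask"},
    },
    "configs": [
        {"name": "search_issues", "permission_policy": {"type": "always_allow"}},
        {"name": "delete_issue", "enabled": False},
    ],
}


def effective_config(toolset: dict, tool_name: str) -> dict:
    """Hypothetical helper: merge one tool's override with default_config."""
    default = toolset.get("default_config") or {}
    override = next(
        (c for c in toolset.get("configs") or [] if c["name"] == tool_name), {}
    )

    def pick(field: str):
        # A field set on the tool's entry overrides the default_config setting.
        return override.get(field, default.get(field))

    enabled = pick("enabled")
    return {
        # enabled defaults to true when neither level sets it.
        "enabled": True if enabled is None else enabled,
        # None means neither level set a policy.
        "permission_policy": pick("permission_policy"),
    }


print(effective_config(mcp_toolset, "delete_issue"))
```

In this sketch each field resolves on its own, so `delete_issue` is disabled but still inherits the `always_ask` policy.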
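
For a custom tool, the client's side of the allow, ask, and deny flow might look like the following sketch. It assumes that `evaluated_permission` holds the strings `"allow"`, `"ask"`, or `"deny"`, and that the event carries `id` and `input` fields. The `run_tool`, `confirm`, and `send` callbacks are hypothetical stand-ins for your own code, and the arguments to `send` are not the wire format of the reply events.

```python
from typing import Any, Callable


def handle_custom_tool_use(
    event: dict,
    run_tool: Callable[[dict], Any],  # hypothetical: executes the tool locally
    confirm: Callable[[dict], bool],  # hypothetical: asks the user
    send: Callable[[str, str, Any], None],  # hypothetical: emits a reply event
) -> None:
    # Assumption: these field names and decision strings match the event.
    decision = event["evaluated_permission"]
    event_id = event["id"]

    if decision == "deny":
        # The server closes the call itself, so there is nothing to run or send.
        return
    if decision == "ask":
        # Confirmation comes first and names the event ID.
        allowed = confirm(event)
        send("user.tool_confirmation", event_id, allowed)
        if not allowed:
            return
    elif decision != "allow":
        raise ValueError(f"unexpected decision: {decision}")

    # Reached on allow, or on ask once the call was confirmed.
    send("user.custom_tool_result", event_id, run_tool(event["input"]))


# Usage with a made-up event; replies are collected instead of sent.
sent = []
handle_custom_tool_use(
    {"id": "evt_example", "evaluated_permission": "ask", "input": {"n": 2}},
    run_tool=lambda args: args["n"] * 2,
    confirm=lambda _event: True,
    send=lambda kind, event_id, body: sent.append((kind, event_id, body)),
)
print(sent)
```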
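
The conditions under which a thread is offered a memory tool can be sketched as a filter over the seven tool names. This is a rough model for reasoning about a configuration. The `offered_memory_tools` helper is hypothetical, the session's stores are reduced to a list of access modes, and `"read_only"` is an assumed name for any mode other than `read_write`.

```python
READ_TOOLS = ["memory_list", "memory_read", "memory_search"]
WRITE_TOOLS = ["memory_write", "memory_str_replace", "memory_append", "memory_delete"]


def offered_memory_tools(entry: dict, store_modes: list) -> list:
    """Hypothetical helper: names of the memory tools a thread would be offered."""
    if not store_modes:
        return []  # no memory_store resource on the session

    default_enabled = (entry.get("default_config") or {}).get("enabled")
    if default_enabled is None:
        default_enabled = True  # enabled defaults to true

    # Null configs is treated as an empty array.
    overrides = {c["name"]: c.get("enabled") for c in entry.get("configs") or []}
    can_write = "read_write" in store_modes

    offered = []
    for name in READ_TOOLS + WRITE_TOOLS:
        enabled = overrides.get(name)
        if enabled is None:
            # Assumption: a missing or null override uses the default.
            enabled = default_enabled
        # Writing tools also need a store attached as read_write.
        if enabled and (name in READ_TOOLS or can_write):
            offered.append(name)
    return offered


# Every memory tool except memory_delete is enabled.
memory_toolset = {
    "type": "memory_toolset_20261030",
    "configs": [{"name": "memory_delete", "enabled": False}],
}
print(offered_memory_tools(memory_toolset, ["read_write"]))
print(offered_memory_tools(memory_toolset, ["read_only"]))  # assumed mode name
```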

## Returns
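
Several response fields are unions tagged by `type`. As a minimal sketch of reading one, the code checks `id` against its documented pattern and derives a key for the caller from `created_by`. The sample values and the `creator_key` helper are hypothetical, and the response is assumed to be already parsed from JSON.

```python
import re
from typing import Optional

# Pattern from the id field; fullmatch replaces the ^ and $ anchors.
AGENT_ID = re.compile(r"agent_(local_)?01[1-9A-HJ-NP-Za-km-z]{22}")


def creator_key(created_by: Optional[dict]) -> Optional[str]:
    """Hypothetical helper: an identifier for whoever created the agent."""
    if created_by is None:
        return None  # no creator was recorded
    kind = created_by["type"]
    if kind == "person_actor":
        # Combine the identity provider with the subject at that provider.
        return f"{created_by['issuer']}|{created_by['subject']}"
    if kind == "role_actor":
        return created_by["role_id"]
    if kind == "iam_user_actor":
        # Renaming the user changes its ARN but not its ID.
        return created_by["iam_user_id"]
    if kind == "root_user_actor":
        return created_by["arn"]
    raise ValueError(f"unknown actor type: {kind}")


# Made-up, partial response used only for illustration.
agent = {
    "type": "agent",
    "id": "agent_01" + "A" * 22,
    "created_by": {
        "type": "iam_user_actor",
        "arn": "arn:aws:iam::123456789012:user/example",
        "iam_user_id": "EXAMPLE_USER_ID",
    },
}
print(bool(AGENT_ID.fullmatch(agent["id"])), creator_key(agent["created_by"]))
```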
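
The tool filters under the `web_fetch` tool's `url_sources` (`client_tool_results` and `server_tool_results`) take one of four forms or null. One way to interpret a returned filter is sketched here; the `results_contribute_urls` helper and the tool names are hypothetical, and the check is meant only for inspecting a configuration.

```python
from typing import Optional


def results_contribute_urls(tool_filter: Optional[dict], tool_name: str) -> bool:
    """Hypothetical helper: do this tool's results contribute fetchable URLs?"""
    if tool_filter is None:
        return True  # null means not set, which allows every tool's results
    kind = tool_filter["type"]
    if kind == "all":
        return True
    if kind == "none":
        return False
    # Names are compared exactly, so the match is case-sensitive.
    named = {ref["name"] for ref in tool_filter.get("tools", [])}
    if kind == "only":
        return tool_name in named
    if kind == "except":
        return tool_name not in named
    raise ValueError(f"unknown filter type: {kind}")


# Made-up filter: only lookup_docs results contribute URLs.
only_docs = {
    "type": "only",
    "tools": [{"type": "tool_reference", "name": "lookup_docs"}],
}
print(results_contribute_urls(only_docs, "lookup_docs"))  # True
print(results_contribute_urls(only_docs, "Lookup_Docs"))  # False
```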

- `BetaManagedAgentsBedrockAgent object`

  A Managed Agents `agent` on Amazon Bedrock.

  - `type: "agent"`

  - `id: string`

    Unique identifier of the agent.

    pattern: ^agent_(local_)?01[1-9A-HJ-NP-Za-km-z]{22}$

  - `archived_at: string or null`

    When the agent was archived. Null if not archived.

    format: date-time

  - `created_at: string`

    When version 1 was created. The same on every version.

    format: date-time

  - `created_by: BetaManagedAgentsCallerIdentity or null`

    The caller that created the agent. The same on every version. Null when no creator was recorded.

    - `BetaManagedAgentsPersonActor object`

      A person who signed in through an identity provider.

      - `type: "person_actor"`

      - `issuer: string`

        The person's identity provider.

        maxLength: 512

      - `subject: string`

        The person's subject at that identity provider.

        maxLength: 1024

    - `BetaManagedAgentsRoleActor object`

      An IAM role.

      - `type: "role_actor"`

      - `arn: string`

        The IAM role's ARN.

        maxLength: 768

      - `role_id: string`

        The IAM role's unique ID.

        maxLength: 128

    - `BetaManagedAgentsIAMUserActor object`

      An IAM user.

      - `type: "iam_user_actor"`

      - `arn: string`

        The IAM user's ARN at the time of the request. Renaming the user changes its ARN but not its ID.

        maxLength: 768

      - `iam_user_id: string`

        The IAM user's unique ID.

        maxLength: 128

    - `BetaManagedAgentsRootUserActor object`

      The root user of an AWS account.

      - `type: "root_user_actor"`

      - `arn: string`

        The root user's ARN.

        maxLength: 768

  - `description: string or null`

    Description of what the agent does. Null until set.

  - `mcp_servers: array of BetaManagedAgentsGatewayMCPServer`

    MCP servers the agent connects to.

    - `BetaManagedAgentsAWSAgentCoreGatewayMCPServer object`

      MCP server connection through an Amazon Bedrock AgentCore gateway, as returned in API responses.

      - `type: "aws_agentcore_gateway"`

      - `gateway_arn: string`

        ARN of the gateway.

      - `name: string`

        Unique name of this server, referenced by `mcp_toolset` configurations.

  - `metadata: map[string]`

    Arbitrary key-value metadata.

  - `model: BetaManagedAgentsModelConfig`

    Model the agent uses.

    - `id: BetaManagedAgentsModel`

      The model that powers the agent.

      See [models](https://docs.anthropic.com/en/docs/models-overview) for additional details and options.

      - `"claude-opus-5-6"`

        Powerful intelligence for coding, knowledge work, and long-running agents

      - `"claude-sonnet-5-6"`

        Efficient model for coding and agents

      - `"claude-fable-5-2"`

        Built for the most ambitious work in coding, enterprise workflows, and the sciences

      - `"claude-haiku-5-5"`

        Fastest model for high-volume, real-time tasks

      - `"claude-sonnet-5-5"`

        Efficient model for coding and agents

      - `"claude-opus-5-5"`

        Powerful intelligence for coding, knowledge work, and long-running agents

      - `"claude-fable-5-1"`

        Frontier intelligence for ambitious tasks across coding, scientific discovery, and enterprise workflows

      - `"claude-sonnet-5"`

        Efficient model for coding and agents

      - `"claude-fable-5"`

        Next generation of intelligence for the hardest knowledge work and coding problems

      - `"claude-opus-5"`

        Powerful intelligence for long-running agents and coding

      - `"claude-opus-4-8"`

        Powerful intelligence for long-running agents and coding

      - `"claude-opus-4-7"`

        Powerful intelligence for long-running agents and coding

      - `"claude-opus-4-6"`

        Powerful intelligence for long-running agents and coding

      - `"claude-sonnet-4-6"`

        Best combination of speed and intelligence

      - `"claude-haiku-4-5"`

      - `"claude-haiku-4-5-20251001"`

      - `"claude-opus-4-5"`

        **Deprecated**: Will reach end-of-life on January 22, 2027. Please migrate to claude-opus-5-5. Visit https://docs.anthropic.com/en/docs/resources/model-deprecations for more information.

        Powerful intelligence for long-running agents and coding

      - `"claude-opus-4-5-20251101"`

        **Deprecated**: Will reach end-of-life on January 22, 2027. Please migrate to claude-opus-5-5. Visit https://docs.anthropic.com/en/docs/resources/model-deprecations for more information.

        Powerful intelligence for long-running agents and coding

      - `string`

    - `effort: optional BetaManagedAgentsEffortLow or BetaManagedAgentsEffortMedium or BetaManagedAgentsEffortHigh or 2 more`

      How hard Claude works on each inference call. One of `low`, `medium`, `high`, `xhigh`, `max`. Always present; resolved to the per-model default at save time when not supplied.

      - `BetaManagedAgentsEffortLow object`

        Low effort. Favors latency over reasoning depth.

        - `type: "low"`

      - `BetaManagedAgentsEffortMedium object`

        Medium effort. Balances latency and reasoning depth.

        - `type: "medium"`

      - `BetaManagedAgentsEffortHigh object`

        High effort. Favors reasoning depth.

        - `type: "high"`

      - `BetaManagedAgentsEffortXHigh object`

        Extra-high effort. Not all models accept this level.

        - `type: "xhigh"`

      - `BetaManagedAgentsEffortMax object`

        Maximum effort. Favors reasoning depth over latency.

        - `type: "max"`

    - `inference_geo: optional string`

      Geographic region for model inference. When unset, requests fall back to the workspace's `default_inference_geo`.

    - `speed: optional "standard" or "fast"`

      Inference speed mode. `fast` provides significantly faster output token generation at premium pricing. Defaults to `standard`. Not all models support `fast`; invalid combinations are rejected at create time.

      - `"standard"`

      - `"fast"`

  - `multiagent: BetaManagedAgentsBedrockMultiagent or null`

    Multiagent orchestration configuration. Null when the agent is single-threaded.

    - `BetaManagedAgentsBedrockMultiagentCoordinator object`

      Resolved coordinator topology with a concrete agent roster.

      - `type: "coordinator"`

      - `agents: array of BetaManagedAgentsBedrockMultiagentRosterEntry`

        Agents the coordinator may spawn as session threads, each resolved to a specific version.

        - `BetaManagedAgentsAgentReference object`

          A resolved agent reference with a concrete version.

          - `type: "agent"`

          - `id: string`

          - `version: number`

            format: int32

  - `name: string`

    Human-readable name of the agent.

  - `resource_arn: string or null`

    ARN of the agent itself, not of an IAM role. It never changes. Null for an agent that was created without one.

    maxLength: 512

  - `skills: array of BetaManagedAgentsSandboxSkill`

    Folders of skills available to the agent.

    - `BetaManagedAgentsSandboxPathSkill object`

      A folder in the session's sandbox that contains skills, as returned in API responses.

      - `type: "sandbox_path"`

      - `path: string`

        Absolute path of the folder.

    - `BetaManagedAgentsS3MountSkill object`

      An S3 folder that contains skills, as returned in API responses.

      - `type: "s3_mount"`

      - `mount_path: string`

        Where the folder is mounted in the sandbox.

      - `region: string`

        AWS Region of the bucket.

      - `s3_uri: string`

        The S3 folder, with exactly one trailing `/`. `{session_id}` is returned as written.

  - `system: string or null`

    System prompt. Null until set.

  - `tools: array of BetaManagedAgentsBedrockAgentTool`

    Tool configurations available to the agent, with every default filled in.

    - `BetaManagedAgentsAgentToolset20260401 object`

      - `type: "agent_toolset_20260401"`

      - `configs: array of BetaManagedAgentsAgentToolConfig`

        - `BetaManagedAgentsBashToolConfig object`

          Configuration for the bash tool.

          - `type: "bash"`

          - `enabled: boolean`

          - `name: "bash"`

          - `permission_policy: BetaManagedAgentsAlwaysAllowPolicy or BetaManagedAgentsAlwaysAskPolicy or BetaManagedAgentsAutoPolicy`

            Permission policy for tool execution.

            - `BetaManagedAgentsAlwaysAllowPolicy object`

              Tool calls are automatically approved without user confirmation.

              - `type: "always_allow"`

            - `BetaManagedAgentsAlwaysAskPolicy object`

              Tool calls require user confirmation before execution.

              - `type: "always_ask"`

            - `BetaManagedAgentsAutoPolicy object`

              The server decides each tool call individually. Based on the tool, its input, and the session content so far, it judges whether the call is safe to execute or high-risk: a safe call evaluates to allow, and a high-risk call evaluates to deny. A call the server cannot judge evaluates to ask or, for some causes, to deny, for example when the organization is out of credits or has reached a spend limit.

              - `type: "auto"`

        - `BetaManagedAgentsEditToolConfig object`

          Configuration for the edit tool.

          - `type: "edit"`

          - `enabled: boolean`

          - `name: "edit"`

          - `permission_policy: BetaManagedAgentsAlwaysAllowPolicy or BetaManagedAgentsAlwaysAskPolicy or BetaManagedAgentsAutoPolicy`

            Permission policy for tool execution.

            - `BetaManagedAgentsAlwaysAllowPolicy object`

              Tool calls are automatically approved without user confirmation.

            - `BetaManagedAgentsAlwaysAskPolicy object`

              Tool calls require user confirmation before execution.

            - `BetaManagedAgentsAutoPolicy object`

              The server decides each tool call individually. Based on the tool, its input, and the session content so far, it judges whether the call is safe to execute or high-risk: a safe call evaluates to allow, and a high-risk call evaluates to deny. A call the server cannot judge evaluates to ask or, for some causes, to deny, for example when the organization is out of credits or has reached a spend limit.

        - `BetaManagedAgentsReadToolConfig object`

          Configuration for the read tool.

          - `type: "read"`

          - `enabled: boolean`

          - `name: "read"`

          - `permission_policy: BetaManagedAgentsAlwaysAllowPolicy or BetaManagedAgentsAlwaysAskPolicy or BetaManagedAgentsAutoPolicy`

            Permission policy for tool execution.

            - `BetaManagedAgentsAlwaysAllowPolicy object`

              Tool calls are automatically approved without user confirmation.

            - `BetaManagedAgentsAlwaysAskPolicy object`

              Tool calls require user confirmation before execution.

            - `BetaManagedAgentsAutoPolicy object`

              The server decides each tool call individually. Based on the tool, its input, and the session content so far, it judges whether the call is safe to execute or high-risk: a safe call evaluates to allow, and a high-risk call evaluates to deny. A call the server cannot judge evaluates to ask or, for some causes, to deny, for example when the organization is out of credits or has reached a spend limit.

        - `BetaManagedAgentsWriteToolConfig object`

          Configuration for the write tool.

          - `type: "write"`

          - `enabled: boolean`

          - `name: "write"`

          - `permission_policy: BetaManagedAgentsAlwaysAllowPolicy or BetaManagedAgentsAlwaysAskPolicy or BetaManagedAgentsAutoPolicy`

            Permission policy for tool execution.

            - `BetaManagedAgentsAlwaysAllowPolicy object`

              Tool calls are automatically approved without user confirmation.

            - `BetaManagedAgentsAlwaysAskPolicy object`

              Tool calls require user confirmation before execution.

            - `BetaManagedAgentsAutoPolicy object`

              The server decides each tool call individually. Based on the tool, its input, and the session content so far, it judges whether the call is safe to execute or high-risk: a safe call evaluates to allow, and a high-risk call evaluates to deny. A call the server cannot judge evaluates to ask or, for some causes, to deny, for example when the organization is out of credits or has reached a spend limit.

        - `BetaManagedAgentsGlobToolConfig object`

          Configuration for the glob tool.

          - `type: "glob"`

          - `enabled: boolean`

          - `name: "glob"`

          - `permission_policy: BetaManagedAgentsAlwaysAllowPolicy or BetaManagedAgentsAlwaysAskPolicy or BetaManagedAgentsAutoPolicy`

            Permission policy for tool execution.

            - `BetaManagedAgentsAlwaysAllowPolicy object`

              Tool calls are automatically approved without user confirmation.

            - `BetaManagedAgentsAlwaysAskPolicy object`

              Tool calls require user confirmation before execution.

            - `BetaManagedAgentsAutoPolicy object`

              The server decides each tool call individually. Based on the tool, its input, and the session content so far, it judges whether the call is safe to execute or high-risk: a safe call evaluates to allow, and a high-risk call evaluates to deny. A call the server cannot judge evaluates to ask or, for some causes, to deny, for example when the organization is out of credits or has reached a spend limit.

        - `BetaManagedAgentsGrepToolConfig object`

          Configuration for the grep tool.

          - `type: "grep"`

          - `enabled: boolean`

          - `name: "grep"`

          - `permission_policy: BetaManagedAgentsAlwaysAllowPolicy or BetaManagedAgentsAlwaysAskPolicy or BetaManagedAgentsAutoPolicy`

            Permission policy for tool execution.

            - `BetaManagedAgentsAlwaysAllowPolicy object`

              Tool calls are automatically approved without user confirmation.

            - `BetaManagedAgentsAlwaysAskPolicy object`

              Tool calls require user confirmation before execution.

            - `BetaManagedAgentsAutoPolicy object`

              The server decides each tool call individually. Based on the tool, its input, and the session content so far, it judges whether the call is safe to execute or high-risk: a safe call evaluates to allow, and a high-risk call evaluates to deny. A call the server cannot judge evaluates to ask or, for some causes, to deny, for example when the organization is out of credits or has reached a spend limit.

        - `BetaManagedAgentsWebFetchToolConfig object`

          Configuration for the `web_fetch` tool.

          - `type: "web_fetch"`

          - `enabled: boolean`

          - `name: "web_fetch"`

          - `permission_policy: BetaManagedAgentsAlwaysAllowPolicy or BetaManagedAgentsAlwaysAskPolicy or BetaManagedAgentsAutoPolicy`

            Permission policy for tool execution.

            - `BetaManagedAgentsAlwaysAllowPolicy object`

              Tool calls are automatically approved without user confirmation.

            - `BetaManagedAgentsAlwaysAskPolicy object`

              Tool calls require user confirmation before execution.

            - `BetaManagedAgentsAutoPolicy object`

              The server decides each tool call individually. Based on the tool, its input, and the session content so far, it judges whether the call is safe to execute or high-risk: a safe call evaluates to allow, and a high-risk call evaluates to deny. A call the server cannot judge evaluates to ask or, for some causes, to deny, for example when the organization is out of credits or has reached a spend limit.

          - `url_sources: BetaManagedAgentsWebFetchURLSources or null`

            Which sources contribute URLs the tool may fetch, always in the object form. Null when not set, which allows every source.

            - `client_tool_results: BetaManagedAgentsWebFetchURLSourceToolFilter or null`

              Which custom tools' results contribute URLs that may be fetched. Null when not set, which allows every custom tool's results.

              - `BetaManagedAgentsWebFetchURLSourceAll object`

                Every URL from this source may be fetched. This is the default.

                - `type: "all"`

              - `BetaManagedAgentsWebFetchURLSourceNone object`

                This source contributes no URLs that may be fetched.

                - `type: "none"`

              - `BetaManagedAgentsWebFetchURLSourceOnly object`

                Only the named tools' results contribute URLs that may be fetched.

                - `type: "only"`

                - `tools: array of BetaManagedAgentsWebFetchURLSourceToolReference`

                  The tools whose results contribute. Between 1 and 128 entries, each with a different name. An empty list is rejected; use `"none"` to exclude every tool's results.

                  - `type: "tool_reference"`

                    Must be "tool_reference".

                  - `name: string`

                    Name of the tool. Compared exactly, so matching is case-sensitive.

                    minLength: 1, maxLength: 128

              - `BetaManagedAgentsWebFetchURLSourceExcept object`

                Every tool's results contribute URLs that may be fetched, except the named tools' results.

                - `type: "except"`

                - `tools: array of BetaManagedAgentsWebFetchURLSourceToolReference`

                  The tools whose results do not contribute. Between 1 and 128 entries, each with a different name. An empty list is rejected; use `"all"` to include every tool's results.

                  - `type: "tool_reference"`

                    Must be "tool_reference".

                  - `name: string`

                    Name of the tool. Compared exactly, so matching is case-sensitive.

                    minLength: 1, maxLength: 128

            - `server_tool_results: BetaManagedAgentsWebFetchURLSourceToolFilter or null`

              Which of the `web_search` and `web_fetch` tools' results contribute URLs that may be fetched. Null when not set, which allows both.

            - `user_input: BetaManagedAgentsWebFetchURLSourceUserInput or null`

              Whether URLs in the text of user messages may be fetched. Null when not set, which allows them.

              - `BetaManagedAgentsWebFetchURLSourceAll object`

                Every URL from this source may be fetched. This is the default.

              - `BetaManagedAgentsWebFetchURLSourceNone object`

                This source contributes no URLs that may be fetched.

          - `allowed_domains: optional array of string`

          - `blocked_domains: optional array of string`

          - `max_content_tokens: optional number or null`

            format: int32

        - `BetaManagedAgentsWebSearchToolConfig object`

          Configuration for the `web_search` tool.

          - `type: "web_search"`

          - `enabled: boolean`

          - `name: "web_search"`

          - `permission_policy: BetaManagedAgentsAlwaysAllowPolicy or BetaManagedAgentsAlwaysAskPolicy or BetaManagedAgentsAutoPolicy`

            Permission policy for tool execution.

            - `BetaManagedAgentsAlwaysAllowPolicy object`

              Tool calls are automatically approved without user confirmation.

            - `BetaManagedAgentsAlwaysAskPolicy object`

              Tool calls require user confirmation before execution.

            - `BetaManagedAgentsAutoPolicy object`

              The server decides each tool call individually. Based on the tool, its input, and the session content so far, it judges whether the call is safe to execute or high-risk: a safe call evaluates to allow, and a high-risk call evaluates to deny. A call the server cannot judge evaluates to ask or, for some causes, to deny, for example when the organization is out of credits or has reached a spend limit.

          - `allowed_domains: optional array of string`

          - `blocked_domains: optional array of string`

          - `user_location: optional BetaManagedAgentsUserLocation or null`

            Approximate user location for search result localization.

            - `type: "approximate"`

              Location precision. Only "approximate" is supported.

            - `city: optional string or null`

              City name.

              minLength: 1, maxLength: 255

            - `country: optional string or null`

              Two-letter ISO 3166-1 country code, uppercase.

              pattern: ^[A-Z]{2}$

            - `region: optional string or null`

              Region or state name.

              minLength: 1, maxLength: 255

            - `timezone: optional string or null`

              IANA timezone identifier, e.g. "America/Los_Angeles".

              minLength: 1, maxLength: 255

      - `default_config: BetaManagedAgentsAgentToolsetDefaultConfig`

        Resolved default configuration for agent tools.

        - `enabled: boolean`

        - `permission_policy: BetaManagedAgentsAlwaysAllowPolicy or BetaManagedAgentsAlwaysAskPolicy or BetaManagedAgentsAutoPolicy`

          Permission policy for tool execution.

          - `BetaManagedAgentsAlwaysAllowPolicy object`

            Tool calls are automatically approved without user confirmation.

          - `BetaManagedAgentsAlwaysAskPolicy object`

            Tool calls require user confirmation before execution.

          - `BetaManagedAgentsAutoPolicy object`

            The server decides each tool call individually. Based on the tool, its input, and the session content so far, it judges whether the call is safe to execute or high-risk: a safe call evaluates to allow, and a high-risk call evaluates to deny. A call the server cannot judge evaluates to ask or, for some causes, to deny, for example when the organization is out of credits or has reached a spend limit.

    - `BetaManagedAgentsMCPToolset object`

      - `type: "mcp_toolset"`

      - `configs: array of BetaManagedAgentsMCPToolConfig`

        - `enabled: boolean`

        - `name: string`

        - `permission_policy: BetaManagedAgentsAlwaysAllowPolicy or BetaManagedAgentsAlwaysAskPolicy or BetaManagedAgentsAutoPolicy`

          Permission policy for tool execution.

          - `BetaManagedAgentsAlwaysAllowPolicy object`

            Tool calls are automatically approved without user confirmation.

          - `BetaManagedAgentsAlwaysAskPolicy object`

            Tool calls require user confirmation before execution.

          - `BetaManagedAgentsAutoPolicy object`

            The server decides each tool call individually. Based on the tool, its input, and the session content so far, it judges whether the call is safe to execute or high-risk: a safe call evaluates to allow, and a high-risk call evaluates to deny. A call the server cannot judge evaluates to ask or, for some causes, to deny, for example when the organization is out of credits or has reached a spend limit.

      - `default_config: BetaManagedAgentsMCPToolsetDefaultConfig`

        Resolved default configuration for all tools from an MCP server.

        - `enabled: boolean`

        - `permission_policy: BetaManagedAgentsAlwaysAllowPolicy or BetaManagedAgentsAlwaysAskPolicy or BetaManagedAgentsAutoPolicy`

          Permission policy for tool execution.

          - `BetaManagedAgentsAlwaysAllowPolicy object`

            Tool calls are automatically approved without user confirmation.

          - `BetaManagedAgentsAlwaysAskPolicy object`

            Tool calls require user confirmation before execution.

          - `BetaManagedAgentsAutoPolicy object`

            The server decides each tool call individually. Based on the tool, its input, and the session content so far, it judges whether the call is safe to execute or high-risk: a safe call evaluates to allow, and a high-risk call evaluates to deny. A call the server cannot judge evaluates to ask or, for some causes, to deny, for example when the organization is out of credits or has reached a spend limit.

      - `mcp_server_name: string`

    - `BetaManagedAgentsCustomTool object`

      A custom tool as returned in API responses.

      - `type: "custom"`

      - `description: string`

      - `input_schema: BetaManagedAgentsCustomToolInputSchema`

        JSON Schema for custom tool input parameters.

        - `type: "object"`

        - `properties: optional map[unknown] or null`

        - `required: optional array of string or null`

      - `name: string`

      - `permission_policy: optional BetaManagedAgentsAlwaysAllowPolicy or BetaManagedAgentsAlwaysAskPolicy or BetaManagedAgentsAutoPolicy`

        Permission policy for this tool. Can be absent when no policy was set; an absent policy means `always_allow`.

        - `BetaManagedAgentsAlwaysAllowPolicy object`

          Tool calls are automatically approved without user confirmation.

        - `BetaManagedAgentsAlwaysAskPolicy object`

          Tool calls require user confirmation before execution.

        - `BetaManagedAgentsAutoPolicy object`

          The server evaluates each tool call individually, based on the tool, its input, and the session content so far. A call judged safe evaluates to allow, and a call judged high-risk evaluates to deny. A call the server cannot judge evaluates to ask or, for some causes, to deny (for example, when the organization is out of credits or has reached a spend limit).

    - `BetaManagedAgentsMemoryToolset20261030 object`

      The memory toolset of an agent, with every default filled in.

      - `type: "memory_toolset_20261030"`

      - `configs: array of BetaManagedAgentsMemoryToolConfig`

        The tool configuration entries sent in the request, in the order they were sent. Empty if the request sent none.

        - `type: BetaManagedAgentsMemoryToolName`

          The same value as `name`.

          - `"memory_list"`

          - `"memory_read"`

          - `"memory_search"`

          - `"memory_write"`

          - `"memory_str_replace"`

          - `"memory_append"`

          - `"memory_delete"`

        - `enabled: boolean`

        - `name: BetaManagedAgentsMemoryToolName`

          Memory tool identifier. `memory_list`, `memory_read`, and `memory_search` are read operations. `memory_write`, `memory_str_replace`, `memory_append`, and `memory_delete` are write operations.

        - `permission_policy: BetaManagedAgentsAlwaysAllowPolicy or BetaManagedAgentsAlwaysAskPolicy or BetaManagedAgentsAutoPolicy`

          Permission policy for tool execution.

          - `BetaManagedAgentsAlwaysAllowPolicy object`

            Tool calls are automatically approved without user confirmation.

          - `BetaManagedAgentsAlwaysAskPolicy object`

            Tool calls require user confirmation before execution.

          - `BetaManagedAgentsAutoPolicy object`

            The server evaluates each tool call individually, based on the tool, its input, and the session content so far. A call judged safe evaluates to allow, and a call judged high-risk evaluates to deny. A call the server cannot judge evaluates to ask or, for some causes, to deny (for example, when the organization is out of credits or has reached a spend limit).

      - `default_config: BetaManagedAgentsAgentToolsetDefaultConfig`

        Resolved default configuration for agent tools.

  - `updated_at: string`

    The time at which this version of the agent was written.

    format: date-time

  - `version: number`

    The agent's current version. Starts at 1 and increments when an update changes the agent.

    format: int32

  - `execution_identity: optional BetaManagedAgentsBedrockExecutionIdentity or null`

    The IAM role that a session of this agent can take when its create-session request names no role (see the description of `execution_identity` on create session). The value is an object: `{"type": "aws_role", "role_arn": "<role ARN>"}`. This field does not restrict the roles of the agent's sessions, because a create-session request can name a different role. It is not the execution role of the session's sandbox. The field is null only for an agent stored without a role, and no request can create such an agent.

    - `BetaManagedAgentsAWSRoleExecutionIdentity object`

      An AWS IAM role principal as returned in API responses.

      - `type: "aws_role"`

      - `role_arn: string`

        The IAM role's ARN.
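
The memory tool and permission policy rules above can be sketched as two small client-side lookups. The function names `memory_tool_access` and `policy_outcomes` are hypothetical. The sketch lists only the outcomes of the `always_allow` and `always_ask` policies; the actual judgment under the auto policy is made by the server.

```bash
# Hypothetical helper: report whether a memory tool reads or writes.
memory_tool_access() {
  case "$1" in
    memory_list|memory_read|memory_search) echo "read" ;;
    memory_write|memory_str_replace|memory_append|memory_delete) echo "write" ;;
    *) echo "unknown memory tool: $1" >&2; return 1 ;;
  esac
}

# Hypothetical helper: list the outcomes a policy type can produce.
# An empty argument stands for a custom tool returned with no policy,
# which means always_allow.
policy_outcomes() {
  case "${1:-always_allow}" in
    always_allow) echo "allow" ;;
    always_ask) echo "ask" ;;
    *) echo "policy not covered: $1" >&2; return 1 ;;
  esac
}

memory_tool_access memory_append  # prints "write"
policy_outcomes ""                # prints "allow"
```

The empty-argument fallback applies only to custom tools, since the toolset schemas above list `permission_policy` as a non-optional response field.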

## Example

```bash
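# Requires AWS_REGION, AWS_ACCESS_KEY_ID, AWS_SECRET_ACCESS_KEY, and AWS_SESSION_TOKEN.
# --aws-sigv4 (curl 7.75.0 or later) signs the request; -d makes it a POST.
curl "https://bedrock.$AWS_REGION.amazonaws.com/anthropic/v1/agents" \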
    -H 'Content-Type: application/json' \
    -H 'anthropic-version: 2026-10-21' \
    -H 'anthropic-beta: managed-agents-2026-04-01' \
    --aws-sigv4 "aws:amz:$AWS_REGION:bedrock" \
    --user "$AWS_ACCESS_KEY_ID:$AWS_SECRET_ACCESS_KEY" \
    -H "x-amz-security-token: $AWS_SESSION_TOKEN" \
    -d '{
          "execution_identity": {
            "role_arn": "arn:aws:iam::111122223333:role/ExampleAgentRole",
            "type": "aws_role"
          },
          "model": "us.anthropic.claude-sonnet-5-5",
          "name": "My First Agent",
          "description": "A general-purpose starter agent.",
          "metadata": {
            "foo": "bar"
          },
          "skills": [
            {
              "path": "/workspace/skills",
              "type": "sandbox_path"
            }
          ],
          "system": "You are a general-purpose agent that can research, write code, run commands, and use connected tools to complete the user'\''s task end to end.",
          "tools": [
            {
              "type": "agent_toolset_20260401"
            }
          ]
        }'
```
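
A minimal variant of this request, adding a custom tool, might look like the sketch below. The `lookup_order` tool, its `order_id` parameter, and the `agent_body` and `create_agent` functions are hypothetical.

```bash
# Hypothetical helper: print the JSON request body.
# lookup_order and order_id are hypothetical names.
agent_body() {
  cat <<'EOF'
{
  "execution_identity": {
    "role_arn": "arn:aws:iam::111122223333:role/ExampleAgentRole",
    "type": "aws_role"
  },
  "model": "us.anthropic.claude-sonnet-5-5",
  "name": "My First Agent",
  "tools": [
    {
      "type": "custom",
      "name": "lookup_order",
      "description": "Look up an order by its ID.",
      "input_schema": {
        "type": "object",
        "properties": {"order_id": {"type": "string"}},
        "required": ["order_id"]
      }
    }
  ]
}
EOF
}

# Hypothetical helper: POST the body with SigV4 signing.
create_agent() {
  curl "https://bedrock.$AWS_REGION.amazonaws.com/anthropic/v1/agents" \
      -H 'Content-Type: application/json' \
      -H 'anthropic-version: 2026-10-21' \
      -H 'anthropic-beta: managed-agents-2026-04-01' \
      --aws-sigv4 "aws:amz:$AWS_REGION:bedrock" \
      --user "$AWS_ACCESS_KEY_ID:$AWS_SECRET_ACCESS_KEY" \
      -H "x-amz-security-token: $AWS_SESSION_TOKEN" \
      -d "$(agent_body)"
}
```

With the AWS variables set, calling `create_agent` sends the request. The quoted heredoc (`<<'EOF'`) keeps the shell from expanding the JSON, so apostrophes in the body need no escaping.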

### Response (200)

```json
{
  "id": "agent_011CZkYpogX7uDKUyvBTophP",
  "archived_at": null,
  "created_at": "2026-03-15T10:00:00Z",
  "created_by": {
    "arn": "arn:aws:iam::111122223333:role/ExampleRole",
    "role_id": "AROAEXAMPLEID",
    "type": "role_actor"
  },
  "description": "A general-purpose starter agent.",
  "mcp_servers": [
    {
      "gateway_arn": "arn:aws:bedrock-agentcore:us-east-1:111122223333:gateway/example-gateway-a1b2c3d4e5",
      "name": "example-mcp",
      "type": "aws_agentcore_gateway"
    }
  ],
  "metadata": {
    "foo": "bar"
  },
  "model": {
    "id": "us.anthropic.claude-sonnet-5-5",
    "effort": {
      "type": "low"
    },
    "inference_geo": "inference_geo",
    "speed": "standard"
  },
  "multiagent": null,
  "name": "My First Agent",
  "resource_arn": null,
  "skills": [
    {
      "path": "/workspace/skills",
      "type": "sandbox_path"
    }
  ],
  "system": "You are a general-purpose agent that can research, write code, run commands, and use connected tools to complete the user's task end to end.",
  "tools": [
    {
      "configs": [],
      "default_config": {
        "enabled": true,
        "permission_policy": {
          "type": "always_ask"
        }
      },
      "type": "agent_toolset_20260401"
    },
    {
      "configs": [],
      "default_config": {
        "enabled": true,
        "permission_policy": {
          "type": "always_ask"
        }
      },
      "mcp_server_name": "example-mcp",
      "type": "mcp_toolset"
    }
  ],
  "type": "agent",
  "updated_at": "2026-03-15T10:00:00Z",
  "version": 1,
  "execution_identity": {
    "role_arn": "arn:aws:iam::111122223333:role/ExampleAgentRole",
    "type": "aws_role"
  }
}
```
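
The `execution_identity` in this response acts as a fallback rather than a limit on session roles. A minimal sketch of that precedence follows: a session can take the agent's role when the create-session request names none (see the text of `execution_identity` on create session). The `session_role` function and the `ExampleSessionRole` ARN are hypothetical.

```bash
# Hypothetical helper: pick the role for a new session.
# A session can take the agent's role when the request names no role.
session_role() {
  local requested_role="$1" agent_role="$2"
  printf '%s\n' "${requested_role:-$agent_role}"
}

agent_role="arn:aws:iam::111122223333:role/ExampleAgentRole"

# No role in the create-session request: prints the agent's role ARN.
session_role "" "$agent_role"

# A role named in the request (hypothetical ARN): prints that ARN instead.
session_role "arn:aws:iam::111122223333:role/ExampleSessionRole" "$agent_role"
```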