---
title: Create Agent
url: https://platform.claude.com/docs/en/api/beta/agents/create
---

# Create Agent

See the [Amazon Bedrock version](/docs/en/api/http/beta/bedrock/agents/create.md) of this page.

**POST** `/v1/agents`

Creates an agent.
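
A minimal sketch of a request to this endpoint, sending only the two required body fields (`model` and `name`), the API version header, and the required beta header. The agent name and the `build_create_agent_request` helper are placeholders for illustration.

```python
import json
import os
import urllib.request

BASE_URL = "https://api.anthropic.com"


def build_create_agent_request(body, api_key):
    """Hypothetical helper: build (but do not send) a POST /v1/agents request."""
    return urllib.request.Request(
        f"{BASE_URL}/v1/agents",
        data=json.dumps(body).encode("utf-8"),
        headers={
            "content-type": "application/json",
            "x-api-key": api_key,  # API key authentication header.
            "anthropic-version": "2026-10-21",
            "anthropic-beta": "managed-agents-2026-04-01",  # Required beta flag.
        },
        method="POST",
    )


request = build_create_agent_request(
    {"model": "claude-opus-5-5", "name": "my-first-agent"},  # Hypothetical name.
    os.environ.get("ANTHROPIC_API_KEY", "placeholder-key"),
)
```

Passing `request` to `urllib.request.urlopen` would send it.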

## Headers

- `"anthropic-version": optional string`

  The version of the Claude API you want to use.

  Read more about versioning and our version history [here](https://platform.claude.com/docs/en/api/versioning?sdk=http).

- `"anthropic-beta": optional array of AnthropicBeta`

  This endpoint is in beta: requests must send `managed-agents-2026-04-01` in this header.

  - `string`

  - `"computer-use-2024-10-22"`

  - `"computer-use-2025-01-24"`

  - `"output-128k-2025-02-19"`

  - `"mcp-client-2025-04-04"`

  - `"mcp-client-2025-11-20"`

  - `"dev-full-thinking-2025-05-14"`

  - `"interleaved-thinking-2025-05-14"`

  - `"code-execution-2025-05-22"`

  - `"context-1m-2025-08-07"`

  - `"context-management-2025-06-27"`

  - `"model-context-window-exceeded-2025-08-26"`

  - `"fast-mode-2026-02-01"`

  - `"output-300k-2026-03-24"`

  - `"user-profiles-2026-03-24"`

  - `"user-profiles-2026-08-18"`

  - `"user-profiles-2026-09-04"`

  - `"advisor-tool-2026-03-01"`

  - `"managed-agents-2026-04-01"`

  - `"dreaming-2026-04-21"`

  - `"thinking-token-count-2026-05-13"`

  - `"server-side-fallback-2026-06-01"`

  - `"server-side-fallback-2026-07-01"`

  - `"fallback-credit-2026-06-01"`

  - `"fallback-credit-2026-07-01"`

  - `"agent-memory-2026-07-22"`

  - `"mid-conversation-tool-changes-2026-07-01"`

  - `"compact-2026-01-12"`

  - `"computer-use-2025-11-24"`

  - `"mcp-tunnels-2026-06-22"`

  - `"structured-outputs-2025-11-13"`

  - `"task-budgets-2026-03-13"`

  - `"thinking-display-updates-2026-08-18"`

  - `"mid-conversation-output-config-2026-07-01"`

  - `"thinking-binding-controls-2026-08-01"`

  - `"mid-conversation-system-clear-at-2026-08-21"`

  - `"compact-2026-09-04"`

  - `"inline-tools-2026-09-15"`

  - `"mcp-client-2026-09-15"`

  - `"ce-plugins-2026-09-01"`

  - `"spend-limit-reads-2026-09-26"`

  - `"telemetry-destinations-2026-08-11"`

  - `"webhooks-2026-10-07"`

  - `"admin-user-sign-out-2026-10-08"`

  - `"message-threads-2026-08-12"`

  - `"analytics-usage-cost-2026-08-24"`

  - `"experimental-claude-tag-2026-10-21"`

  - `"admin-ip-allowlist-2026-10-22"`

  - `"ce-claude-code-managed-settings-2026-10-06"`

  - `"ce-connectors-2026-09-16"`

  - `"ce-project-tags-2026-10-09"`

  - `"efs-2026-10-01"`

  - `"google-managed-data-controls-2026-09-01"`

  - `"mcp-client-2026-11-21"`

  - `"platform-efs-attestation-2026-11-05"`

  - `"resumption-2026-10-08"`

  - `"thinking-display-titles-2026-12-01"`

  - `"user-profiles-billing-2026-10-01"`

- `"anthropic-workspace-id": optional string`

  Optional header to select the Workspace for this request. The value is a Workspace ID (for example, `wrkspc_011CZkZaBF1tNoB5wlCeusgy`).

  Only needed for credentials that can act on more than one Workspace. A credential that belongs to a specific Workspace may omit it; if sent, it must match that Workspace.
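
The header rules above can be sketched as a small helper that always includes the required beta flag and only sends the Workspace header when one is given. The `build_headers` name is hypothetical, not something this page defines.

```python
REQUIRED_BETA = "managed-agents-2026-04-01"


def build_headers(extra_betas=(), workspace_id=None, version="2026-10-21"):
    """Hypothetical helper."""
    # dict.fromkeys removes duplicates while keeping the required flag first.
    betas = list(dict.fromkeys([REQUIRED_BETA, *extra_betas]))
    headers = {
        "anthropic-version": version,
        # Multiple betas are sent as one comma-separated value.
        "anthropic-beta": ",".join(betas),
    }
    # Only credentials that span several Workspaces need this header.
    if workspace_id is not None:
        headers["anthropic-workspace-id"] = workspace_id
    return headers


headers = build_headers(
    workspace_id="wrkspc_011CZkZaBF1tNoB5wlCeusgy",
)
```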

## Body parameters
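
To show how the nested fields fit together, here is a sketch of a request body that configures the built-in toolset with per-tool overrides, plus a client-side check of the domain-list rules for `web_fetch` and `web_search`. Field names come from this reference. The agent name, system prompt, token limit, and the `check_domain_filters` helper are hypothetical.

```python
body = {
    "model": "claude-opus-5-5",
    "name": "docs-researcher",  # Hypothetical name.
    "system": "Answer questions using the product documentation.",  # Hypothetical.
    "tools": [
        {
            "type": "agent_toolset_20260401",
            "configs": [
                # Ask the user before running any shell command.
                {"name": "bash", "permission_policy": {"type": "always_ask"}},
                # Turn off the write tool entirely.
                {"name": "write", "enabled": False},
                {
                    "name": "web_fetch",
                    "allowed_domains": ["docs.example.com"],
                    "max_content_tokens": 20000,  # Hypothetical limit.
                    "url_sources": {
                        "user_input": "all",
                        "client_tool_results": "none",
                        # Of the server tools, only web_search results supply URLs.
                        "server_tool_results": {
                            "type": "only",
                            "tools": [{"type": "tool_reference", "name": "web_search"}],
                        },
                    },
                },
            ],
        }
    ],
}


def check_domain_filters(config):
    """Hypothetical check of the documented domain-list constraints."""
    if "allowed_domains" in config and "blocked_domains" in config:
        raise ValueError("allowed_domains and blocked_domains cannot be combined")
    for key in ("allowed_domains", "blocked_domains"):
        # An empty list is rejected; the field should be omitted instead.
        if key in config and not 1 <= len(config[key]) <= 64:
            raise ValueError(f"{key} must have between 1 and 64 entries")


for tool_config in body["tools"][0]["configs"]:
    check_domain_filters(tool_config)
```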

- `model: BetaManagedAgentsModel or BetaManagedAgentsModelConfigParams`

  Model identifier. Accepts either a [model string](https://platform.claude.com/docs/en/about-claude/models/overview?sdk=http#latest-models-comparison), e.g. `claude-opus-5-5`, or a `model_config` object for additional configuration control.

  - `BetaManagedAgentsModel = "claude-opus-5-6" or "claude-sonnet-5-6" or "claude-fable-5-2" or 15 more or string`

    The model that will power your agent.

    See [models](https://docs.anthropic.com/en/docs/models-overview) for additional details and options.

    - `"claude-opus-5-6"`

      Powerful intelligence for coding, knowledge work, and long-running agents

    - `"claude-sonnet-5-6"`

      Efficient model for coding and agents

    - `"claude-fable-5-2"`

      Built for the most ambitious work in coding, enterprise workflows, and the sciences

    - `"claude-haiku-5-5"`

      Fastest model for high-volume, real-time tasks

    - `"claude-sonnet-5-5"`

      Efficient model for coding and agents

    - `"claude-opus-5-5"`

      Powerful intelligence for coding, knowledge work, and long-running agents

    - `"claude-fable-5-1"`

      Frontier intelligence for ambitious tasks across coding, scientific discovery, and enterprise workflows

    - `"claude-sonnet-5"`

      Efficient model for coding and agents

    - `"claude-fable-5"`

      Next generation of intelligence for the hardest knowledge work and coding problems

    - `"claude-opus-5"`

      Powerful intelligence for long-running agents and coding

    - `"claude-opus-4-8"`

      Powerful intelligence for long-running agents and coding

    - `"claude-opus-4-7"`

      Powerful intelligence for long-running agents and coding

    - `"claude-opus-4-6"`

      Powerful intelligence for long-running agents and coding

    - `"claude-sonnet-4-6"`

      Best combination of speed and intelligence

    - `"claude-haiku-4-5"`

    - `"claude-haiku-4-5-20251001"`

    - `"claude-opus-4-5"`

      **Deprecated**: Will reach end-of-life on January 22, 2027. Please migrate to `claude-opus-5-5`. Visit https://docs.anthropic.com/en/docs/resources/model-deprecations for more information.

      Powerful intelligence for long-running agents and coding

    - `"claude-opus-4-5-20251101"`

      **Deprecated**: Will reach end-of-life on January 22, 2027. Please migrate to `claude-opus-5-5`. Visit https://docs.anthropic.com/en/docs/resources/model-deprecations for more information.

      Powerful intelligence for long-running agents and coding

    - `string`

  - `BetaManagedAgentsModelConfigParams object`

    An object that selects the model and gives additional control over how it is used.

    - `id: BetaManagedAgentsModel`

      The model that will power your agent.

      See [models](https://docs.anthropic.com/en/docs/models-overview) for additional details and options.

    - `effort: optional "low" or "medium" or "high" or 2 more or BetaManagedAgentsEffortLow or BetaManagedAgentsEffortMedium or 3 more or null`

      How hard Claude works on each inference call. Accepts a bare level string (`"high"`) or `{"type": "high"}`. On create, omitting it resolves the per-model default; on update, omitting it leaves the stored value unchanged.

      - `"low"`

        Low effort. Favors latency over reasoning depth.

      - `"medium"`

        Medium effort. Balances latency and reasoning depth.

      - `"high"`

        High effort. Favors reasoning depth.

      - `"xhigh"`

        Extra-high effort. Not all models accept this level.

      - `"max"`

        Maximum effort. Favors reasoning depth over latency.

      - `BetaManagedAgentsEffortLow object`

        Low effort. Favors latency over reasoning depth.

        - `type: "low"`

      - `BetaManagedAgentsEffortMedium object`

        Medium effort. Balances latency and reasoning depth.

        - `type: "medium"`

      - `BetaManagedAgentsEffortHigh object`

        High effort. Favors reasoning depth.

        - `type: "high"`

      - `BetaManagedAgentsEffortXHigh object`

        Extra-high effort. Not all models accept this level.

        - `type: "xhigh"`

      - `BetaManagedAgentsEffortMax object`

        Maximum effort. Favors reasoning depth over latency.

        - `type: "max"`

    - `inference_geo: optional string or null`

      Geographic region for model inference. When unset, requests fall back to the workspace's `default_inference_geo`. On update, `model` is replaced as a whole object, so omitting `inference_geo` clears it.

    - `speed: optional "standard" or "fast" or null`

      Inference speed mode. `fast` provides significantly faster output token generation at premium pricing. Defaults to `standard`. Not all models support `fast`; invalid combinations are rejected at create time.

      - `"standard"`

      - `"fast"`
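
The two accepted shapes of `model`, and the two accepted shapes of `effort`, can be sketched as follows. The `effort_level` helper is hypothetical, and it only checks the level name: whether a given model accepts a level such as `xhigh` is decided by the server.

```python
EFFORT_LEVELS = {"low", "medium", "high", "xhigh", "max"}

# Short form: a bare model string.
model_as_string = "claude-opus-5-5"

# Object form: the same model with explicit effort and speed.
model_as_object = {
    "id": "claude-opus-5-5",
    "effort": {"type": "high"},  # Equivalent to the bare string "high".
    "speed": "standard",
}


def effort_level(effort):
    """Hypothetical helper: return the level name from either effort form."""
    level = effort if isinstance(effort, str) else effort["type"]
    if level not in EFFORT_LEVELS:
        raise ValueError(f"unknown effort level: {level}")
    return level
```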

- `name: string`

  Human-readable name for the agent.

  minLength: 1, maxLength: 256

- `description: optional string or null`

  Description of what the agent does.

  maxLength: 2048

- `execution_identity: optional BetaManagedAgentsExecutionIdentityParams or null`

  Execution principal for runs of this agent. Omitting it, sending null, or sending `{"type": "service_account"}` stores the default.

  - `BetaManagedAgentsAWSRoleExecutionIdentityParams object`

    An AWS IAM role principal.

    - `type: "aws_role"`

    - `role_arn: string`

      The IAM role's ARN, e.g. `arn:aws:iam::123456789012:role/my-agent-runner`. Maximum 2048 characters.

      maxLength: 2048, pattern: `^arn:aws(-[a-z]+)*:iam::[0-9]{12}:role/[\w+=,.@/-]+$`

  - `BetaManagedAgentsServiceAccountExecutionIdentityParams object`

    The Anthropic-managed service account, which is the default execution principal. Carries no identifier.

    - `type: "service_account"`
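
A minimal sketch of building `execution_identity` with the `role_arn` constraints checked on the client. The pattern and length limit come from this page. The `execution_identity` helper name is hypothetical.

```python
import re

# Pattern from the reference.
ROLE_ARN = re.compile(
    r"^arn:aws(-[a-z]+)*:iam::[0-9]{12}:role/[\w+=,.@/-]+$"
)


def execution_identity(role_arn=None):
    """Hypothetical helper: an AWS role if an ARN is given, else the default."""
    if role_arn is None:
        return {"type": "service_account"}
    if len(role_arn) > 2048 or not ROLE_ARN.fullmatch(role_arn):
        raise ValueError(f"invalid IAM role ARN: {role_arn}")
    return {"type": "aws_role", "role_arn": role_arn}


identity = execution_identity("arn:aws:iam::123456789012:role/my-agent-runner")
```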

- `mcp_servers: optional array of BetaManagedAgentsURLMCPServerParams`

  MCP servers this agent connects to. Maximum 20. Names must be unique within the array. Every server must be referenced by an `mcp_toolset` in `tools`; unreferenced servers are rejected. See the [MCP connector guide](https://platform.claude.com/docs/en/managed-agents/mcp-connector?sdk=http).

  - `type: "url"`

  - `name: string`

    Unique name for this server, referenced by `mcp_toolset` configurations. 1-255 characters.

    minLength: 1, maxLength: 255

  - `url: string`

    Endpoint URL for the MCP server.

    maxLength: 2048
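
The `mcp_servers` rules (at most 20 servers, unique names, every server referenced from `tools`) can be checked before sending a request. This sketch assumes the toolset entry has `type` set to `mcp_toolset` and names its server in a field called `mcp_server_name`. The server name, URL, and `check_mcp_servers` helper are hypothetical.

```python
mcp_servers = [
    # Hypothetical server name and URL.
    {"type": "url", "name": "tickets", "url": "https://mcp.example.com/mcp"},
]
# Assumption: the toolset refers to its server through "mcp_server_name".
tools = [{"type": "mcp_toolset", "mcp_server_name": "tickets"}]


def check_mcp_servers(servers, tools):
    """Hypothetical check of the documented mcp_servers constraints."""
    names = [server["name"] for server in servers]
    if len(names) > 20:
        raise ValueError("at most 20 MCP servers are allowed")
    if len(set(names)) != len(names):
        raise ValueError("MCP server names must be unique")
    referenced = {t["mcp_server_name"] for t in tools if t["type"] == "mcp_toolset"}
    unreferenced = set(names) - referenced
    if unreferenced:
        raise ValueError(f"unreferenced MCP servers: {sorted(unreferenced)}")


check_mcp_servers(mcp_servers, tools)
```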

- `metadata: optional map[string]`

  Arbitrary key-value metadata. Maximum 16 pairs, with keys up to 64 characters and values up to 512 characters.
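
A short sketch of those `metadata` limits as a client-side check. The example keys and values and the `metadata_is_valid` helper are hypothetical.

```python
def metadata_is_valid(metadata):
    """Hypothetical check: up to 16 string pairs within the length limits."""
    return len(metadata) <= 16 and all(
        isinstance(value, str) and len(key) <= 64 and len(value) <= 512
        for key, value in metadata.items()
    )


metadata = {"team": "support", "environment": "staging"}  # Hypothetical values.
```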

- `multiagent: optional BetaManagedAgentsMultiagentParams or null`

  Multiagent orchestration configuration.

  - `BetaManagedAgentsMultiagentCoordinatorParams object`

    Recommendation: use `multiagent_20261001` instead of `coordinator`. A coordinator topology: the session's primary thread orchestrates work by spawning session threads, each running an agent drawn from the `agents` roster.

    - `type: "coordinator"`

    - `agents: array of BetaManagedAgentsMultiagentRosterEntryParams`

      Agents the coordinator may spawn as session threads. 1–20 entries. Each entry is an agent ID string, an agent reference object (`type` of `"agent"`, an `id`, and an optional `version`), `{"type":"self"}` to allow recursive self-invocation, or an `advisor` entry. Entries must reference distinct agents (after resolving `self` and string forms), with at most one `self`. Referenced agents must exist, must not be archived, and must not themselves have `multiagent` set (depth limit 1).

      - `string`

      - `BetaManagedAgentsAgentParams object`

        Specification for an agent. Provide a specific `version`, or use the short form `agent="agent_id"` for the most recent version.

        - `type: "agent"`

        - `id: string`

          The `agent` ID.

          minLength: 1, maxLength: 128

        - `version: optional number`

          The specific `agent` version to use. Omit to use the latest version. Must be at least 1 if specified.

          format: int32

      - `BetaManagedAgentsMultiagentSelfParams object`

        Sentinel roster entry meaning "the agent that owns this configuration". Resolved server-side to a concrete agent reference.

        - `type: "self"`

      - `BetaManagedAgentsAdvisorParams object`

        Platform advisor roster entry: a model the session's primary thread may consult mid-turn. At most one per roster; the entry occupies the roster name `anthropic.advisor`.

        - `type: "advisor"`

        - `model: string`

          A Claude model ID. The model must be permitted as an advisor for this agent's model.

          minLength: 1, maxLength: 256

  - `BetaManagedAgentsMultiagent20261001Params object`

    Multiagent configuration with three members (`advisor`, `subagents`, and `workflows`), each enabled or disabled independently.

    On an update, if the agent's stored `multiagent` also has type `multiagent_20261001`, this configuration is merged into the stored one, level by level, instead of replacing it. A key that the update omits keeps its stored value. A key sent as `null` takes its default, on create as well, so `"workflows": null` enables workflows. An object sent with a `type` other than the stored one replaces the stored object, and the keys that it omits take their defaults. A `predefined_agents` list that is sent replaces the stored list.

    Every object that is sent needs its `type`, and an enabled `advisor` needs its `model`. Other validation applies to the merged result.

    - `type: "multiagent_20261001"`

    - `advisor: optional BetaManagedAgentsMultiagentAdvisorParams or null`

      Whether the session's primary thread can consult an advisor model. Defaults to disabled.

      - `BetaManagedAgentsMultiagentAdvisorEnabledParams object`

        The session's primary thread can consult `model` mid-turn.

        - `type: "enabled"`

        - `model: string`

          A Claude model ID. The model must be permitted as an advisor for this agent's model.

          minLength: 1, maxLength: 256

      - `BetaManagedAgentsMultiagentAdvisorDisabledParams object`

        The agent has no advisor.

        - `type: "disabled"`

    - `subagents: optional BetaManagedAgentsMultiagentSubagentsParams or null`

      Whether the agent can spawn session threads. Defaults to enabled.

      - `BetaManagedAgentsMultiagentSubagentsEnabledParams object`

        The agent can spawn session threads. Each thread runs a predefined agent, which is a saved agent in `predefined_agents`, or an inline agent, which the agent defines when it spawns the thread and which is not saved. If `inline_agents` is disabled, `predefined_agents` must name at least one agent.

        - `type: "enabled"`

        - `inline_agents: optional BetaManagedAgentsMultiagentInlineAgentsParams or null`

          Whether the agent can define inline agents when it spawns session threads. Defaults to enabled.

          - `BetaManagedAgentsMultiagentInlineAgentsEnabledParams object`

            The agent can define inline agents.

            - `type: "enabled"`

          - `BetaManagedAgentsMultiagentInlineAgentsDisabledParams object`

            The agent cannot define inline agents.

            - `type: "disabled"`

        - `predefined_agents: optional array of BetaManagedAgentsMultiagentPredefinedAgentParams or null`

          Predefined agents that this agent can spawn as session threads. At most 20. Defaults to null. Null and an empty list both mean no predefined agents. This list is separate from `workflows.predefined_agents`, and an agent in one list is not added to the other.

          - `string`

          - `BetaManagedAgentsAgentParams object`

            Specification for an agent. Provide a specific `version`, or use the short form `agent="agent_id"` for the most recent version.

          - `BetaManagedAgentsMultiagentSelfParams object`

            Sentinel roster entry meaning "the agent that owns this configuration". Resolved server-side to a concrete agent reference.

      - `BetaManagedAgentsMultiagentSubagentsDisabledParams object`

        The agent cannot spawn session threads.

        - `type: "disabled"`

    - `workflows: optional BetaManagedAgentsMultiagentWorkflowsParams or null`

      Whether the agent can start workflow runs. Defaults to enabled.

      - `BetaManagedAgentsMultiagentWorkflowsEnabledParams object`

        The agent can start workflow runs. Each run follows a plan, a program that the agent writes. A plan can use predefined agents, which are the saved agents in `predefined_agents`, and inline agents, which it defines itself and which are not saved. If `inline_agents` is disabled, `predefined_agents` must name at least one agent.

        - `type: "enabled"`

        - `inline_agents: optional BetaManagedAgentsMultiagentInlineAgentsParams or null`

          Whether a run's plan can define inline agents. Defaults to enabled.

        - `predefined_agents: optional array of BetaManagedAgentsMultiagentPredefinedAgentParams or null`

          Predefined agents that a run's plan can use. At most 20. Defaults to null. Null and an empty list both mean no predefined agents. This list is separate from `subagents.predefined_agents`, and an agent in one list is not added to the other.

          - `string`

          - `BetaManagedAgentsAgentParams object`

            Specification for an agent. Provide a specific `version`, or use the short form `agent="agent_id"` for the most recent version.

          - `BetaManagedAgentsMultiagentSelfParams object`

            Sentinel roster entry meaning "the agent that owns this configuration". Resolved server-side to a concrete agent reference.

      - `BetaManagedAgentsMultiagentWorkflowsDisabledParams object`

        The agent cannot start workflow runs.

        - `type: "disabled"`
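
The merge rules for `multiagent_20261001` can be modeled with a small recursive function. This is a sketch of the documented behavior, not the server's implementation. It assumes that a key absent from the result means "use the default". The `merge` function, the agent ID `agent_a`, and the choice of advisor model are hypothetical.

```python
import copy

# Defaults as documented for each key.
KEY_DEFAULTS = {
    "advisor": {"type": "disabled"},
    "subagents": {"type": "enabled"},
    "workflows": {"type": "enabled"},
    "inline_agents": {"type": "enabled"},
    "predefined_agents": None,
}


def merge(stored, update):
    """Hypothetical model of the level-by-level merge."""
    if stored.get("type") != update["type"]:
        # A different type replaces the object. Assumption: absent keys mean defaults.
        stored = {}
    merged = copy.deepcopy(stored)  # Omitted keys keep their stored values.
    for key, value in update.items():
        if value is None:
            merged[key] = copy.deepcopy(KEY_DEFAULTS[key])  # null resets to default.
        elif isinstance(value, dict):
            merged[key] = merge(stored.get(key) or {}, value)  # Descend one level.
        else:
            merged[key] = copy.deepcopy(value)  # Strings and lists replace outright.
    return merged


stored = {
    "type": "multiagent_20261001",
    "advisor": {"type": "enabled", "model": "claude-opus-5-5"},  # Hypothetical choice.
    "subagents": {"type": "enabled", "predefined_agents": ["agent_a"]},  # Hypothetical ID.
    "workflows": {"type": "disabled"},
}
update = {
    "type": "multiagent_20261001",
    "subagents": {"type": "enabled", "inline_agents": {"type": "disabled"}},
    "workflows": None,
}
result = merge(stored, update)
```

In `result`, the advisor is unchanged, `subagents` keeps `agent_a` while disabling inline agents, and `workflows` returns to its enabled default.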

- `skills: optional array of BetaManagedAgentsSkillParams`

  Skills available to the agent.

  - `BetaManagedAgentsAnthropicSkillParams object`

    An Anthropic-managed skill.

    - `type: "anthropic"`

    - `skill_id: string`

      Identifier of the Anthropic skill (e.g., `xlsx`).

      minLength: 1, maxLength: 64

    - `version: optional string or null`

      Version to pin. Defaults to latest if omitted.

      minLength: 1, maxLength: 64

  - `BetaManagedAgentsCustomSkillParams object`

    A user-created custom skill.

    - `type: "custom"`

    - `skill_id: string`

      Tagged ID of the custom skill (e.g., `skill_01XJ5...`).

      minLength: 1, maxLength: 64

    - `version: optional string or null`

      Version to pin. Defaults to latest if omitted.

      minLength: 1, maxLength: 64
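
A sketch of a `skills` array with one entry of each type. The `skill_entry` helper, the custom skill ID, and the pinned version string are hypothetical placeholders.

```python
def skill_entry(kind, skill_id, version=None):
    """Hypothetical helper: kind is "anthropic" or "custom"."""
    entry = {"type": kind, "skill_id": skill_id}
    # Leaving out version selects the latest one.
    if version is not None:
        entry["version"] = version
    return entry


skills = [
    skill_entry("anthropic", "xlsx"),
    skill_entry("custom", "skill_placeholder", version="1"),  # Placeholder values.
]
```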

- `system: optional string or null`

  System prompt for the agent. Up to 400,000 bytes of UTF-8 text.
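
Because the `system` limit is measured in UTF-8 bytes rather than characters, a length check should encode the text first. A minimal sketch, with a hypothetical `system_prompt_fits` helper:

```python
MAX_SYSTEM_BYTES = 400_000


def system_prompt_fits(text):
    """Hypothetical check against the byte limit, not the character count."""
    return len(text.encode("utf-8")) <= MAX_SYSTEM_BYTES


# U+00E9 takes two bytes in UTF-8, so 200,001 of them exceed the limit.
too_long = "\u00e9" * 200_001
```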

- `tools: optional array of BetaManagedAgentsAgentToolset20260401Params or BetaManagedAgentsMCPToolsetParams or BetaManagedAgentsCustomToolParams`

  Tool configurations available to the agent. At most 256 tools are allowed across all toolsets.

  - `BetaManagedAgentsAgentToolset20260401Params object`

    Configuration for built-in agent tools. Use this to enable or disable groups of tools available to the agent.

    - `type: "agent_toolset_20260401"`

    - `configs: optional array of BetaManagedAgentsAgentToolConfigParams`

      Per-tool configuration overrides.

      - `BetaManagedAgentsBashToolConfigParams object`

        Configuration override for the bash tool.

        - `type: optional "bash"`

        - `name: "bash"`

          Must be "bash".

        - `enabled: optional boolean or null`

          Whether this tool is enabled and available to Claude. Overrides the `default_config` setting.

        - `permission_policy: optional BetaManagedAgentsAlwaysAllowPolicy or BetaManagedAgentsAlwaysAskPolicy or BetaManagedAgentsAutoPolicy or null`

          Permission policy for this tool. Controls whether tool calls are auto-approved or require confirmation.

          - `BetaManagedAgentsAlwaysAllowPolicy object`

            Tool calls are automatically approved without user confirmation.

            - `type: "always_allow"`

          - `BetaManagedAgentsAlwaysAskPolicy object`

            Tool calls require user confirmation before execution.

            - `type: "always_ask"`

          - `BetaManagedAgentsAutoPolicy object`

            The server decides each tool call individually. Based on the tool, its input, and the session content so far, it judges whether the call is safe to execute or high-risk: safe calls are allowed and high-risk calls are denied. If the server cannot reach a judgment, the call evaluates to ask, or for some causes to deny (for example, when the organization is out of credits or has reached a spend limit).

            - `type: "auto"`

      - `BetaManagedAgentsEditToolConfigParams object`

        Configuration override for the edit tool.

        - `type: optional "edit"`

        - `name: "edit"`

          Must be "edit".

        - `enabled: optional boolean or null`

          Whether this tool is enabled and available to Claude. Overrides the `default_config` setting.

        - `permission_policy: optional BetaManagedAgentsAlwaysAllowPolicy or BetaManagedAgentsAlwaysAskPolicy or BetaManagedAgentsAutoPolicy or null`

          Permission policy for this tool. Controls whether tool calls are auto-approved or require confirmation.

          - `BetaManagedAgentsAlwaysAllowPolicy object`

            Tool calls are automatically approved without user confirmation.

          - `BetaManagedAgentsAlwaysAskPolicy object`

            Tool calls require user confirmation before execution.

          - `BetaManagedAgentsAutoPolicy object`

            The server decides each tool call individually. Based on the tool, its input, and the session content so far, it judges whether the call is safe to execute or high-risk: safe calls are allowed and high-risk calls are denied. If the server cannot reach a judgment, the call evaluates to ask, or for some causes to deny (for example, when the organization is out of credits or has reached a spend limit).

      - `BetaManagedAgentsReadToolConfigParams object`

        Configuration override for the read tool.

        - `type: optional "read"`

        - `name: "read"`

          Must be "read".

        - `enabled: optional boolean or null`

          Whether this tool is enabled and available to Claude. Overrides the `default_config` setting.

        - `permission_policy: optional BetaManagedAgentsAlwaysAllowPolicy or BetaManagedAgentsAlwaysAskPolicy or BetaManagedAgentsAutoPolicy or null`

          Permission policy for this tool. Controls whether tool calls are auto-approved or require confirmation.

          - `BetaManagedAgentsAlwaysAllowPolicy object`

            Tool calls are automatically approved without user confirmation.

          - `BetaManagedAgentsAlwaysAskPolicy object`

            Tool calls require user confirmation before execution.

          - `BetaManagedAgentsAutoPolicy object`

            The server decides each tool call individually. Based on the tool, its input, and the session content so far, it judges whether the call is safe to execute or high-risk: safe calls are allowed and high-risk calls are denied. If the server cannot reach a judgment, the call evaluates to ask, or for some causes to deny (for example, when the organization is out of credits or has reached a spend limit).

      - `BetaManagedAgentsWriteToolConfigParams object`

        Configuration override for the write tool.

        - `type: optional "write"`

        - `name: "write"`

          Must be "write".

        - `enabled: optional boolean or null`

          Whether this tool is enabled and available to Claude. Overrides the `default_config` setting.

        - `permission_policy: optional BetaManagedAgentsAlwaysAllowPolicy or BetaManagedAgentsAlwaysAskPolicy or BetaManagedAgentsAutoPolicy or null`

          Permission policy for this tool. Controls whether tool calls are auto-approved or require confirmation.

          - `BetaManagedAgentsAlwaysAllowPolicy object`

            Tool calls are automatically approved without user confirmation.

          - `BetaManagedAgentsAlwaysAskPolicy object`

            Tool calls require user confirmation before execution.

          - `BetaManagedAgentsAutoPolicy object`

            The server decides each tool call individually. Based on the tool, its input, and the session content so far, it judges whether the call is safe to execute or high-risk: safe calls are allowed and high-risk calls are denied. If the server cannot reach a judgment, the call evaluates to ask, or for some causes to deny (for example, when the organization is out of credits or has reached a spend limit).

      - `BetaManagedAgentsGlobToolConfigParams object`

        Configuration override for the glob tool.

        - `type: optional "glob"`

        - `name: "glob"`

          Must be "glob".

        - `enabled: optional boolean or null`

          Whether this tool is enabled and available to Claude. Overrides the `default_config` setting.

        - `permission_policy: optional BetaManagedAgentsAlwaysAllowPolicy or BetaManagedAgentsAlwaysAskPolicy or BetaManagedAgentsAutoPolicy or null`

          Permission policy for this tool. Controls whether tool calls are auto-approved or require confirmation.

          - `BetaManagedAgentsAlwaysAllowPolicy object`

            Tool calls are automatically approved without user confirmation.

          - `BetaManagedAgentsAlwaysAskPolicy object`

            Tool calls require user confirmation before execution.

          - `BetaManagedAgentsAutoPolicy object`

            The server decides each tool call individually. Based on the tool, its input, and the session content so far, it judges whether the call is safe to execute or high-risk: safe calls are allowed and high-risk calls are denied. If the server cannot reach a judgment, the call evaluates to ask, or for some causes to deny (for example, when the organization is out of credits or has reached a spend limit).

      - `BetaManagedAgentsGrepToolConfigParams object`

        Configuration override for the grep tool.

        - `type: optional "grep"`

        - `name: "grep"`

          Must be "grep".

        - `enabled: optional boolean or null`

          Whether this tool is enabled and available to Claude. Overrides the `default_config` setting.

        - `permission_policy: optional BetaManagedAgentsAlwaysAllowPolicy or BetaManagedAgentsAlwaysAskPolicy or BetaManagedAgentsAutoPolicy or null`

          Permission policy for this tool. Controls whether tool calls are auto-approved or require confirmation.

          - `BetaManagedAgentsAlwaysAllowPolicy object`

            Tool calls are automatically approved without user confirmation.

          - `BetaManagedAgentsAlwaysAskPolicy object`

            Tool calls require user confirmation before execution.

          - `BetaManagedAgentsAutoPolicy object`

            The server decides each tool call individually. Based on the tool, its input, and the session content so far, it judges whether the call is safe to execute or high-risk: safe calls are allowed and high-risk calls are denied. If the server cannot reach a judgment, the call evaluates to ask, or for some causes to deny (for example, when the organization is out of credits or has reached a spend limit).

      - `BetaManagedAgentsWebFetchToolConfigParams object`

        Configuration override for the `web_fetch` tool.

        - `type: optional "web_fetch"`

        - `name: "web_fetch"`

          Must be "web_fetch".

        - `allowed_domains: optional array of string`

          Only fetch URLs whose host is one of these domains or a subdomain of one. Each entry is a plain hostname like `docs.example.com` (no scheme, port, or path). At most 64 entries; an empty list is rejected (omit the field instead). Cannot be combined with `blocked_domains`.

        - `blocked_domains: optional array of string`

          Never fetch URLs whose host is one of these domains or a subdomain of one. Each entry is a plain hostname like `ads.example.com` (no scheme, port, or path). At most 64 entries; an empty list is rejected (omit the field instead). Cannot be combined with `allowed_domains`.

        - `enabled: optional boolean or null`

          Whether this tool is enabled and available to Claude. Overrides the `default_config` setting.

        - `max_content_tokens: optional number or null`

          Maximum number of tokens of fetched text content to include in context per call. Does not apply to binary content such as PDFs.

          format: int32

        - `permission_policy: optional BetaManagedAgentsAlwaysAllowPolicy or BetaManagedAgentsAlwaysAskPolicy or BetaManagedAgentsAutoPolicy or null`

          Permission policy for this tool. Controls whether tool calls are auto-approved or require confirmation.

          - `BetaManagedAgentsAlwaysAllowPolicy object`

            Tool calls are automatically approved without user confirmation.

          - `BetaManagedAgentsAlwaysAskPolicy object`

            Tool calls require user confirmation before execution.

          - `BetaManagedAgentsAutoPolicy object`

            The server decides each tool call individually. Based on the tool, its input, and the session content so far, it judges whether the call is safe to execute or high-risk: safe calls are allowed and high-risk calls are denied. If the server cannot reach a judgment, the call evaluates to ask, or for some causes to deny (for example, when the organization is out of credits or has reached a spend limit).

        - `url_sources: optional BetaManagedAgentsWebFetchURLSourcesParams or null`

          Which sources contribute URLs the tool may fetch. Omit to allow every source.

          - `client_tool_results: optional BetaManagedAgentsWebFetchURLSourceToolFilterParams or null`

            Which custom tools' results contribute URLs that may be fetched: `"all"` (the default), `"none"`, or an `only` or `except` list. Each name in a list must be a custom tool in the same `tools` array.

            - `BetaManagedAgentsWebFetchURLSourceShorthand = "all" or "none"`

              String form of a `url_sources` value that has no field other than its `type`: `"all"` means `{"type": "all"}` and `"none"` means `{"type": "none"}`.

              - `"all"`

              - `"none"`

            - `BetaManagedAgentsWebFetchURLSourceToolFilter = BetaManagedAgentsWebFetchURLSourceAll or BetaManagedAgentsWebFetchURLSourceNone or BetaManagedAgentsWebFetchURLSourceOnly or BetaManagedAgentsWebFetchURLSourceExcept`

              Which tools' results contribute URLs that may be fetched.

              - `BetaManagedAgentsWebFetchURLSourceAll object`

                Every URL from this source may be fetched. This is the default.

                - `type: "all"`

              - `BetaManagedAgentsWebFetchURLSourceNone object`

                This source contributes no URLs that may be fetched.

                - `type: "none"`

              - `BetaManagedAgentsWebFetchURLSourceOnly object`

                Only the named tools' results contribute URLs that may be fetched.

                - `type: "only"`

                - `tools: array of BetaManagedAgentsWebFetchURLSourceToolReference`

                  The tools whose results contribute. Between 1 and 128 entries, each with a different name. An empty list is rejected; use `"none"` to exclude every tool's results.

                  - `type: "tool_reference"`

                    Must be "tool_reference".

                  - `name: string`

                    Name of the tool. Matching is exact and case-sensitive.

                    minLength: 1, maxLength: 128

              - `BetaManagedAgentsWebFetchURLSourceExcept object`

                Every tool's results contribute URLs that may be fetched, except the named tools' results.

                - `type: "except"`

                - `tools: array of BetaManagedAgentsWebFetchURLSourceToolReference`

                  The tools whose results do not contribute. Between 1 and 128 entries, each with a different name. An empty list is rejected; use `"all"` to include every tool's results.

                  - `type: "tool_reference"`

                    Must be "tool_reference".

                  - `name: string`

                    Name of the tool. Matching is exact and case-sensitive.

                    minLength: 1, maxLength: 128

          - `server_tool_results: optional BetaManagedAgentsWebFetchURLSourceToolFilterParams or null`

            Which of the `web_search` and `web_fetch` tools' results contribute URLs that may be fetched: `"all"` (the default), `"none"`, or an `only` or `except` list. Each name in a list must be `"web_search"` or `"web_fetch"`.

          - `user_input: optional BetaManagedAgentsWebFetchURLSourceUserInputParams or null`

            Whether URLs in the text of user messages may be fetched: "all" (the default) or "none".

            - `BetaManagedAgentsWebFetchURLSourceShorthand = "all" or "none"`

              String form of a `url_sources` value that has no field other than its type: "all" means `{"type": "all"}` and "none" means `{"type": "none"}`.

            - `BetaManagedAgentsWebFetchURLSourceUserInput = BetaManagedAgentsWebFetchURLSourceAll or BetaManagedAgentsWebFetchURLSourceNone`

              Whether URLs in the text of user messages may be fetched.

              - `BetaManagedAgentsWebFetchURLSourceAll object`

                Every URL from this source may be fetched. This is the default.

              - `BetaManagedAgentsWebFetchURLSourceNone object`

                This source contributes no URLs that may be fetched.

      - `BetaManagedAgentsWebSearchToolConfigParams object`

        Configuration override for the web_search tool.

        - `type: optional "web_search"`

        - `name: "web_search"`

          Must be "web_search".

        - `allowed_domains: optional array of string`

          Only return search results whose host is one of these domains or a subdomain of one. Each entry is a plain hostname like "docs.example.com" (no scheme or port; an optional path suffix is accepted). At most 64 entries; an empty list is rejected (omit the field instead). Cannot be combined with blocked_domains.

        - `blocked_domains: optional array of string`

          Never return search results whose host is one of these domains or a subdomain of one. Each entry is a plain hostname like "ads.example.com" (no scheme or port; an optional path suffix is accepted). At most 64 entries; an empty list is rejected (omit the field instead). Cannot be combined with allowed_domains.

        - `enabled: optional boolean or null`

          Whether this tool is enabled and available to Claude. Overrides the `default_config` setting.

        - `permission_policy: optional BetaManagedAgentsAlwaysAllowPolicy or BetaManagedAgentsAlwaysAskPolicy or BetaManagedAgentsAutoPolicy or null`

          Permission policy for this tool. Controls whether tool calls are auto-approved or require confirmation.

          - `BetaManagedAgentsAlwaysAllowPolicy object`

            Tool calls are automatically approved without user confirmation.

          - `BetaManagedAgentsAlwaysAskPolicy object`

            Tool calls require user confirmation before execution.

          - `BetaManagedAgentsAutoPolicy object`

            The server decides each tool call individually. From the tool, its input, and the session content so far, it judges whether the call is safe to execute or high-risk: a safe call evaluates to allow, and a high-risk call evaluates to deny. A call the server cannot judge evaluates to ask or, for some causes, to deny (for example, when the organization is out of credits or has reached a spend limit).

        - `user_location: optional BetaManagedAgentsUserLocation or null`

          Approximate user location for search result localization.

          - `type: "approximate"`

            Location precision. Only "approximate" is supported.

          - `city: optional string or null`

            City name.

            minLength: 1, maxLength: 255

          - `country: optional string or null`

            Two-letter ISO 3166-1 country code, uppercase.

            pattern: ^[A-Z]{2}$

          - `region: optional string or null`

            Region or state name.

            minLength: 1, maxLength: 255

          - `timezone: optional string or null`

            IANA timezone identifier, e.g. "America/Los_Angeles".

            minLength: 1, maxLength: 255

    - `default_config: optional BetaManagedAgentsAgentToolsetDefaultConfigParams or null`

      Default configuration applied to all tools in this set.

      - `enabled: optional boolean or null`

        Whether tools are enabled and available to Claude by default. Defaults to true if not specified.

      - `permission_policy: optional BetaManagedAgentsAlwaysAllowPolicy or BetaManagedAgentsAlwaysAskPolicy or BetaManagedAgentsAutoPolicy or null`

        Default permission policy for tools. Controls whether tool calls are auto-approved or require confirmation.

        - `BetaManagedAgentsAlwaysAllowPolicy object`

          Tool calls are automatically approved without user confirmation.

        - `BetaManagedAgentsAlwaysAskPolicy object`

          Tool calls require user confirmation before execution.

        - `BetaManagedAgentsAutoPolicy object`

          The server decides each tool call individually. From the tool, its input, and the session content so far, it judges whether the call is safe to execute or high-risk: a safe call evaluates to allow, and a high-risk call evaluates to deny. A call the server cannot judge evaluates to ask or, for some causes, to deny (for example, when the organization is out of credits or has reached a spend limit).

  - `BetaManagedAgentsMCPToolsetParams object`

    Configuration for tools from an MCP server defined in `mcp_servers`.

    - `type: "mcp_toolset"`

    - `mcp_server_name: string`

      Name of the MCP server. Must match a server name from the `mcp_servers` array. 1-255 characters.

      minLength: 1, maxLength: 255

    - `configs: optional array of BetaManagedAgentsMCPToolConfigParams`

      Per-tool configuration overrides.

      - `name: string`

        Name of the MCP tool to configure. 1-128 characters.

        minLength: 1, maxLength: 128

      - `enabled: optional boolean or null`

        Whether this tool is enabled. Overrides the `default_config` setting.

      - `permission_policy: optional BetaManagedAgentsAlwaysAllowPolicy or BetaManagedAgentsAlwaysAskPolicy or BetaManagedAgentsAutoPolicy or null`

        Permission policy for this tool. Overrides the `default_config` setting.

        - `BetaManagedAgentsAlwaysAllowPolicy object`

          Tool calls are automatically approved without user confirmation.

        - `BetaManagedAgentsAlwaysAskPolicy object`

          Tool calls require user confirmation before execution.

        - `BetaManagedAgentsAutoPolicy object`

          The server decides each tool call individually. From the tool, its input, and the session content so far, it judges whether the call is safe to execute or high-risk: a safe call evaluates to allow, and a high-risk call evaluates to deny. A call the server cannot judge evaluates to ask or, for some causes, to deny (for example, when the organization is out of credits or has reached a spend limit).

    - `default_config: optional BetaManagedAgentsMCPToolsetDefaultConfigParams or null`

      Default configuration for all tools from this server.

      - `enabled: optional boolean or null`

        Whether tools are enabled by default. Defaults to true if not specified.

      - `permission_policy: optional BetaManagedAgentsAlwaysAllowPolicy or BetaManagedAgentsAlwaysAskPolicy or BetaManagedAgentsAutoPolicy or null`

        Default permission policy for tools from this server.

        - `BetaManagedAgentsAlwaysAllowPolicy object`

          Tool calls are automatically approved without user confirmation.

        - `BetaManagedAgentsAlwaysAskPolicy object`

          Tool calls require user confirmation before execution.

        - `BetaManagedAgentsAutoPolicy object`

          The server decides each tool call individually. From the tool, its input, and the session content so far, it judges whether the call is safe to execute or high-risk: a safe call evaluates to allow, and a high-risk call evaluates to deny. A call the server cannot judge evaluates to ask or, for some causes, to deny (for example, when the organization is out of credits or has reached a spend limit).

  - `BetaManagedAgentsCustomToolParams object`

    A custom tool that the API client, rather than the agent, runs. Calls reach the client as `agent.custom_tool_use` events, and each event says what the client does next. The tool's `permission_policy` sets how the server decides each call: it allows the call (`always_allow`), asks for a `user.tool_confirmation` first (`always_ask`), or judges each call individually and allows it, asks for confirmation, or refuses it (`auto`).

    - `type: "custom"`

    - `description: string`

      Description of what the tool does, shown to the agent to help it decide when to use the tool.

      minLength: 1

    - `input_schema: BetaManagedAgentsCustomToolInputSchema`

      JSON Schema defining the expected input parameters for the tool.

      - `type: "object"`

      - `properties: optional map[unknown] or null`

      - `required: optional array of string or null`

    - `name: string`

      Unique name for the tool. 1-128 characters; letters, digits, underscores, and hyphens.

      minLength: 1, maxLength: 128, pattern: ^[a-zA-Z0-9_-]{1,128}$

    - `permission_policy: optional BetaManagedAgentsAlwaysAllowPolicy or BetaManagedAgentsAlwaysAskPolicy or BetaManagedAgentsAutoPolicy or null`

      Permission policy for this tool, evaluated by the server for each call. The decision appears in `evaluated_permission` on the call's `agent.custom_tool_use` event. On allow, the client runs the tool and sends `user.custom_tool_result`. On ask, the client first answers with a `user.tool_confirmation` that names the event id; if the client allowed the call, it then runs the tool and sends `user.custom_tool_result` for the same id. On deny, the client does not run the tool: the server itself closes the call with an error result, any result the client sends for that id has no effect, and the agent continues. Defaults to `always_allow`.

      - `BetaManagedAgentsAlwaysAllowPolicy object`

        Tool calls are automatically approved without user confirmation.

      - `BetaManagedAgentsAlwaysAskPolicy object`

        Tool calls require user confirmation before execution.

      - `BetaManagedAgentsAutoPolicy object`

        The server decides each tool call individually. From the tool, its input, and the session content so far, it judges whether the call is safe to execute or high-risk: a safe call evaluates to allow, and a high-risk call evaluates to deny. A call the server cannot judge evaluates to ask or, for some causes, to deny (for example, when the organization is out of credits or has reached a spend limit).
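
The `url_sources` filters for web_fetch can be modeled locally to check which tools' results contribute fetchable URLs. This is a minimal sketch of the rules described above, not the server's implementation. The helpers `normalize` and `contributes` and the tool name `lookup_docs` are hypothetical.

```python
from typing import Optional, Union

Source = Optional[Union[str, dict]]


def normalize(source: Source) -> dict:
    """Hypothetical helper: expand the string shorthand; unset means "all"."""
    if source is None:
        return {"type": "all"}
    if isinstance(source, str):
        return {"type": source}
    return source


def contributes(source: Source, tool_name: str) -> bool:
    """Hypothetical helper: do this tool's results contribute fetchable URLs?"""
    flt = normalize(source)
    if flt["type"] in ("all", "none"):
        return flt["type"] == "all"
    names = [ref["name"] for ref in flt["tools"]]
    # "only" and "except" lists need 1 to 128 entries with distinct names.
    if not 1 <= len(names) <= 128 or len(set(names)) != len(names):
        raise ValueError("tools must hold 1-128 distinct names")
    listed = tool_name in names  # case-sensitive match
    return listed if flt["type"] == "only" else not listed


url_sources = {
    # lookup_docs is made up.
    "client_tool_results": {
        "type": "only",
        "tools": [{"type": "tool_reference", "name": "lookup_docs"}],
    },
    "server_tool_results": {
        "type": "except",
        "tools": [{"type": "tool_reference", "name": "web_fetch"}],
    },
    "user_input": "none",  # shorthand for {"type": "none"}
}
```

With these values, URLs from `lookup_docs` and web_search results may be fetched, while URLs from web_fetch results and user messages may not.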
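
The web_search override has a few constraints that are easy to check before sending a request. A minimal sketch, assuming a hypothetical `web_search_config` helper; it covers only the domain-list and country-code rules stated above, and the domain value is a placeholder.

```python
import re
from typing import List, Optional


def web_search_config(
    allowed: Optional[List[str]] = None,
    blocked: Optional[List[str]] = None,
    country: Optional[str] = None,
) -> dict:
    """Hypothetical helper that builds one web_search entry for `configs`."""
    if allowed is not None and blocked is not None:
        raise ValueError("allowed_domains and blocked_domains cannot be combined")
    config = {"type": "web_search", "name": "web_search"}
    for key, domains in (("allowed_domains", allowed), ("blocked_domains", blocked)):
        if domains is None:
            continue  # omit the field instead of sending an empty list
        if not 1 <= len(domains) <= 64:
            raise ValueError(f"{key} must hold 1-64 entries")
        if any("://" in d for d in domains):
            raise ValueError(f"{key} entries must not include a scheme")
        config[key] = domains
    if country is not None:
        if not re.fullmatch(r"[A-Z]{2}", country):
            raise ValueError("country must be two uppercase letters")
        config["user_location"] = {"type": "approximate", "country": country}
    return config


# Placeholder domain; its subdomains also match, per the field description.
search = web_search_config(allowed=["docs.example.com"], country="US")
```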
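
Per-tool entries in `configs` override a toolset's `default_config`. The following sketch shows one reading of that precedence for an `mcp_toolset`. The `resolve` helper and the server and tool names are hypothetical, and the policy `type` strings are taken from the request schema.

```python
def resolve(toolset: dict, tool_name: str) -> dict:
    """Hypothetical helper: apply a per-tool override over default_config."""
    default = toolset.get("default_config") or {}
    override = next(
        (c for c in toolset.get("configs", []) if c["name"] == tool_name), {}
    )

    def pick(key, fallback):
        for layer in (override, default):
            if key in layer:
                return layer[key]
        return fallback

    return {
        "enabled": pick("enabled", True),  # documented default is true
        "permission_policy": pick("permission_policy", None),  # None: not set
    }


mcp_toolset = {
    "type": "mcp_toolset",
    "mcp_server_name": "tickets",  # hypothetical; must match an mcp_servers name
    "default_config": {"permission_policy": {"type": "always_ask"}},
    "configs": [  # hypothetical tool names
        {"name": "search", "permission_policy": {"type": "always_allow"}},
        {"name": "delete", "enabled": False},
    ],
}
```

Under this reading, `search` runs without confirmation, `delete` is disabled, and every other tool from the server requires confirmation.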
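
A custom tool definition and the client's allow, ask, and deny branches can be sketched together. The `get_order` tool and the `handle` function are hypothetical. The event keys `id` and `input`, and the literal strings `"allow"`, `"ask"`, and `"deny"` for `evaluated_permission`, are assumptions. Replies are shown as plain tuples rather than real event payloads.

```python
import re
from typing import Any, Callable, List, Tuple

# Hypothetical custom tool definition.
custom_tool = {
    "type": "custom",
    "name": "get_order",
    "description": "Look up an order by its id.",
    "input_schema": {
        "type": "object",
        "properties": {"order_id": {"type": "string"}},
        "required": ["order_id"],
    },
    "permission_policy": {"type": "always_ask"},
}
name_ok = re.fullmatch(r"[a-zA-Z0-9_-]{1,128}", custom_tool["name"]) is not None


def handle(
    event: dict,
    approve: Callable[[dict], bool],
    run_tool: Callable[[dict], Any],
) -> List[Tuple[str, str, Any]]:
    """Return (event type, event id, value) tuples the client would send."""
    # Assumption: these event keys and decision strings.
    decision, event_id = event["evaluated_permission"], event["id"]
    if decision == "deny":
        return []  # the server closes the call; do not run the tool
    replies = []
    if decision == "ask":
        allowed = approve(event)
        replies.append(("user.tool_confirmation", event_id, allowed))
        if not allowed:
            return replies
    # Reached on allow, or on ask after the client allowed the call.
    replies.append(("user.custom_tool_result", event_id, run_tool(event["input"])))
    return replies
```

For brevity, the sketch collects replies in order; a real client would send the confirmation before running the tool.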

## Returns
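
Several fields of the returned agent, such as `multiagent`, are unions discriminated by `type`. A minimal sketch of reading that field from a parsed response, assuming hypothetical helpers `spawnable_agents` and `advisor_models`; the agent id and model name in the sample are placeholders.

```python
from typing import List, Optional, Tuple


def spawnable_agents(multiagent: Optional[dict]) -> List[Tuple[str, int]]:
    """Hypothetical helper: saved agents spawnable as session threads."""
    if multiagent is None:
        return []  # single-threaded agent
    if multiagent["type"] == "coordinator":
        # The roster mixes agent references and advisor entries.
        refs = [a for a in multiagent["agents"] if a["type"] == "agent"]
    else:  # multiagent_20261001
        subagents = multiagent["subagents"]
        enabled = subagents["type"] == "enabled"
        refs = subagents["predefined_agents"] if enabled else []
    return [(ref["id"], ref["version"]) for ref in refs]


def advisor_models(multiagent: Optional[dict]) -> List[str]:
    """Hypothetical helper: models the primary thread may consult."""
    if multiagent is None:
        return []
    if multiagent["type"] == "coordinator":
        return [a["model"] for a in multiagent["agents"] if a["type"] == "advisor"]
    advisor = multiagent["advisor"]
    return [advisor["model"]] if advisor["type"] == "enabled" else []


# Placeholder values, not a real API response.
sample = {
    "type": "multiagent_20261001",
    "advisor": {"type": "enabled", "model": "example-model"},
    "subagents": {
        "type": "enabled",
        "inline_agents": {"type": "disabled"},
        "predefined_agents": [{"type": "agent", "id": "example-id", "version": 2}],
    },
    "workflows": {"type": "disabled"},
}
```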

- `BetaManagedAgentsAgent object`

  A Managed Agents `agent`.

  - `type: "agent"`

  - `id: string`

  - `archived_at: string or null`

    When the agent was archived. Null if not archived.

    format: date-time

  - `created_at: string`

    A timestamp in RFC 3339 format.

    format: date-time

  - `description: string or null`

  - `execution_identity: BetaManagedAgentsExecutionIdentity`

    Execution principal for runs of this agent. Always present; `{"type": "service_account"}` when runs carry no customer-named principal.

    - `BetaManagedAgentsAWSRoleExecutionIdentity object`

      An AWS IAM role principal as returned in API responses.

      - `type: "aws_role"`

      - `role_arn: string`

        The IAM role's ARN.

    - `BetaManagedAgentsServiceAccountExecutionIdentity object`

      The Anthropic-managed service account as returned in API responses.

      - `type: "service_account"`

  - `mcp_servers: array of BetaManagedAgentsMCPServerURLDefinition`

    - `type: "url"`

    - `name: string`

    - `url: string`

  - `metadata: map[string]`

  - `model: BetaManagedAgentsModelConfig`

    Model identifier and configuration.

    - `id: BetaManagedAgentsModel`

      The model that will power your agent.

      See [models](https://docs.anthropic.com/en/docs/models-overview) for additional details and options.

      - `"claude-opus-5-6"`

        Powerful intelligence for coding, knowledge work, and long-running agents

      - `"claude-sonnet-5-6"`

        Efficient model for coding and agents

      - `"claude-fable-5-2"`

        Built for the most ambitious work in coding, enterprise workflows, and the sciences

      - `"claude-haiku-5-5"`

        Fastest model for high-volume, real-time tasks

      - `"claude-sonnet-5-5"`

        Efficient model for coding and agents

      - `"claude-opus-5-5"`

        Powerful intelligence for coding, knowledge work, and long-running agents

      - `"claude-fable-5-1"`

        Frontier intelligence for ambitious tasks across coding, scientific discovery, and enterprise workflows

      - `"claude-sonnet-5"`

        Efficient model for coding and agents

      - `"claude-fable-5"`

        Next generation of intelligence for the hardest knowledge work and coding problems

      - `"claude-opus-5"`

        Powerful intelligence for long-running agents and coding

      - `"claude-opus-4-8"`

        Powerful intelligence for long-running agents and coding

      - `"claude-opus-4-7"`

        Powerful intelligence for long-running agents and coding

      - `"claude-opus-4-6"`

        Powerful intelligence for long-running agents and coding

      - `"claude-sonnet-4-6"`

        Best combination of speed and intelligence

      - `"claude-haiku-4-5"`

      - `"claude-haiku-4-5-20251001"`

      - `"claude-opus-4-5"`

        **Deprecated**: Will reach end-of-life on January 22, 2027. Please migrate to claude-opus-5-5. Visit https://docs.anthropic.com/en/docs/resources/model-deprecations for more information.

        Powerful intelligence for long-running agents and coding

      - `"claude-opus-4-5-20251101"`

        **Deprecated**: Will reach end-of-life on January 22, 2027. Please migrate to claude-opus-5-5. Visit https://docs.anthropic.com/en/docs/resources/model-deprecations for more information.

        Powerful intelligence for long-running agents and coding

      - `string`

    - `effort: optional BetaManagedAgentsEffortLow or BetaManagedAgentsEffortMedium or BetaManagedAgentsEffortHigh or 2 more`

      How hard Claude works on each inference call. One of `low`, `medium`, `high`, `xhigh`, `max`. Always present; resolved to the per-model default at save time when not supplied.

      - `BetaManagedAgentsEffortLow object`

        Low effort. Favors latency over reasoning depth.

        - `type: "low"`

      - `BetaManagedAgentsEffortMedium object`

        Medium effort. Balances latency and reasoning depth.

        - `type: "medium"`

      - `BetaManagedAgentsEffortHigh object`

        High effort. Favors reasoning depth.

        - `type: "high"`

      - `BetaManagedAgentsEffortXHigh object`

        Extra-high effort. Not all models accept this level.

        - `type: "xhigh"`

      - `BetaManagedAgentsEffortMax object`

        Maximum effort. Favors reasoning depth over latency.

        - `type: "max"`

    - `inference_geo: optional string`

      Geographic region for model inference. When unset, requests fall back to the workspace's `default_inference_geo`.

    - `speed: optional "standard" or "fast"`

      Inference speed mode. `fast` provides significantly faster output token generation at premium pricing. Defaults to `standard`. Not all models support `fast`; invalid combinations are rejected at create time.

      - `"standard"`

      - `"fast"`

  - `multiagent: BetaManagedAgentsMultiagent or null`

    Multiagent orchestration configuration. Null when the agent is single-threaded.

    - `BetaManagedAgentsMultiagentCoordinator object`

      Resolved coordinator topology with a concrete agent roster.

      - `type: "coordinator"`

      - `agents: array of BetaManagedAgentsAgentReference or BetaManagedAgentsAdvisor`

        Agents the coordinator may spawn as session threads, each resolved to a specific version.

        - `BetaManagedAgentsAgentReference object`

          A resolved agent reference with a concrete version.

          - `type: "agent"`

          - `id: string`

          - `version: number`

            format: int32

        - `BetaManagedAgentsAdvisor object`

          Platform advisor roster entry: a model the session's primary thread may consult mid-turn.

          - `type: "advisor"`

          - `model: string`

            The advisor model id.

    - `BetaManagedAgentsMultiagent20261001 object`

      Resolved multiagent configuration with three members (`advisor`, `subagents`, and `workflows`), each enabled or disabled independently.

      - `type: "multiagent_20261001"`

      - `advisor: BetaManagedAgentsMultiagentAdvisor`

        Whether the session's primary thread can consult an advisor model.

        - `BetaManagedAgentsMultiagentAdvisorEnabled object`

          The session's primary thread can consult `model` mid-turn.

          - `type: "enabled"`

          - `model: string`

            The advisor model id.

        - `BetaManagedAgentsMultiagentAdvisorDisabled object`

          The agent has no advisor.

          - `type: "disabled"`

      - `subagents: BetaManagedAgentsMultiagentSubagents`

        Whether the agent can spawn session threads.

        - `BetaManagedAgentsMultiagentSubagentsEnabled object`

          The agent can spawn session threads.

          - `type: "enabled"`

          - `inline_agents: BetaManagedAgentsMultiagentInlineAgents`

            Whether the agent can define inline (unsaved) agents when it spawns session threads.

            - `BetaManagedAgentsMultiagentInlineAgentsEnabled object`

              The agent can define inline agents.

              - `type: "enabled"`

            - `BetaManagedAgentsMultiagentInlineAgentsDisabled object`

              The agent cannot define inline agents.

              - `type: "disabled"`

          - `predefined_agents: array of BetaManagedAgentsAgentReference`

            Saved agents that this agent can spawn as session threads, each resolved to a specific version.

            - `type: "agent"`

            - `id: string`

            - `version: number`

              format: int32

        - `BetaManagedAgentsMultiagentSubagentsDisabled object`

          The agent cannot spawn session threads.

          - `type: "disabled"`

      - `workflows: BetaManagedAgentsMultiagentWorkflows`

        Whether the agent can start workflow runs.

        - `BetaManagedAgentsMultiagentWorkflowsEnabled object`

          The agent can start workflow runs.

          - `type: "enabled"`

          - `inline_agents: BetaManagedAgentsMultiagentInlineAgents`

            Whether a run's plan can define inline agents, which are not saved.

          - `predefined_agents: array of BetaManagedAgentsAgentReference`

            Saved agents that a run's plan can use, each resolved to a specific version.

            - `type: "agent"`

            - `id: string`

            - `version: number`

              format: int32

        - `BetaManagedAgentsMultiagentWorkflowsDisabled object`

          The agent cannot start workflow runs.

          - `type: "disabled"`

  - `name: string`

  - `skills: array of BetaManagedAgentsAnthropicSkill or BetaManagedAgentsCustomSkill`

    - `BetaManagedAgentsAnthropicSkill object`

      A resolved Anthropic-managed skill.

      - `type: "anthropic"`

      - `skill_id: string`

      - `version: string`

    - `BetaManagedAgentsCustomSkill object`

      A resolved user-created custom skill.

      - `type: "custom"`

      - `skill_id: string`

      - `version: string`

  - `system: string or null`

  - `tools: array of BetaManagedAgentsAgentToolset20260401 or BetaManagedAgentsMCPToolset or BetaManagedAgentsCustomTool`

    - `BetaManagedAgentsAgentToolset20260401 object`

      - `type: "agent_toolset_20260401"`

      - `configs: array of BetaManagedAgentsAgentToolConfig`

        - `BetaManagedAgentsBashToolConfig object`

          Configuration for the bash tool.

          - `type: "bash"`

          - `enabled: boolean`

          - `name: "bash"`

          - `permission_policy: BetaManagedAgentsAlwaysAllowPolicy or BetaManagedAgentsAlwaysAskPolicy or BetaManagedAgentsAutoPolicy`

            Permission policy for tool execution.

            - `BetaManagedAgentsAlwaysAllowPolicy object`

              Tool calls are automatically approved without user confirmation.

              - `type: "always_allow"`

            - `BetaManagedAgentsAlwaysAskPolicy object`

              Tool calls require user confirmation before execution.

              - `type: "always_ask"`

            - `BetaManagedAgentsAutoPolicy object`

              The server decides each tool call individually. From the tool, its input, and the session content so far, it judges whether the call is safe to execute or high-risk: a safe call evaluates to allow, and a high-risk call evaluates to deny. A call the server cannot judge evaluates to ask or, for some causes, to deny (for example, when the organization is out of credits or has reached a spend limit).

              - `type: "auto"`

        - `BetaManagedAgentsEditToolConfig object`

          Configuration for the edit tool.

          - `type: "edit"`

          - `enabled: boolean`

          - `name: "edit"`

          - `permission_policy: BetaManagedAgentsAlwaysAllowPolicy or BetaManagedAgentsAlwaysAskPolicy or BetaManagedAgentsAutoPolicy`

            Permission policy for tool execution.

            - `BetaManagedAgentsAlwaysAllowPolicy object`

              Tool calls are automatically approved without user confirmation.

            - `BetaManagedAgentsAlwaysAskPolicy object`

              Tool calls require user confirmation before execution.

            - `BetaManagedAgentsAutoPolicy object`

              The server decides each tool call individually. From the tool, its input, and the session content so far, it judges whether the call is safe to execute or high-risk: a safe call evaluates to allow, and a high-risk call evaluates to deny. A call the server cannot judge evaluates to ask or, for some causes, to deny (for example, when the organization is out of credits or has reached a spend limit).

        - `BetaManagedAgentsReadToolConfig object`

          Configuration for the read tool.

          - `type: "read"`

          - `enabled: boolean`

          - `name: "read"`

          - `permission_policy: BetaManagedAgentsAlwaysAllowPolicy or BetaManagedAgentsAlwaysAskPolicy or BetaManagedAgentsAutoPolicy`

            Permission policy for tool execution.

            - `BetaManagedAgentsAlwaysAllowPolicy object`

              Tool calls are automatically approved without user confirmation.

            - `BetaManagedAgentsAlwaysAskPolicy object`

              Tool calls require user confirmation before execution.

            - `BetaManagedAgentsAutoPolicy object`

              The server decides each tool call individually. From the tool, its input, and the session content so far, it judges whether the call is safe to execute or high-risk: a safe call evaluates to allow, and a high-risk call evaluates to deny. A call the server cannot judge evaluates to ask or, for some causes, to deny (for example, when the organization is out of credits or has reached a spend limit).

        - `BetaManagedAgentsWriteToolConfig object`

          Configuration for the write tool.

          - `type: "write"`

          - `enabled: boolean`

          - `name: "write"`

          - `permission_policy: BetaManagedAgentsAlwaysAllowPolicy or BetaManagedAgentsAlwaysAskPolicy or BetaManagedAgentsAutoPolicy`

            Permission policy for tool execution.

            - `BetaManagedAgentsAlwaysAllowPolicy object`

              Tool calls are automatically approved without user confirmation.

            - `BetaManagedAgentsAlwaysAskPolicy object`

              Tool calls require user confirmation before execution.

            - `BetaManagedAgentsAutoPolicy object`

              The server decides each tool call individually. From the tool, its input, and the session content so far, it judges whether the call is safe to execute or high-risk: a safe call evaluates to allow, and a high-risk call evaluates to deny. A call the server cannot judge evaluates to ask or, for some causes, to deny (for example, when the organization is out of credits or has reached a spend limit).

        - `BetaManagedAgentsGlobToolConfig object`

          Configuration for the glob tool.

          - `type: "glob"`

          - `enabled: boolean`

          - `name: "glob"`

          - `permission_policy: BetaManagedAgentsAlwaysAllowPolicy or BetaManagedAgentsAlwaysAskPolicy or BetaManagedAgentsAutoPolicy`

            Permission policy for tool execution.

            - `BetaManagedAgentsAlwaysAllowPolicy object`

              Tool calls are automatically approved without user confirmation.

            - `BetaManagedAgentsAlwaysAskPolicy object`

              Tool calls require user confirmation before execution.

            - `BetaManagedAgentsAutoPolicy object`

              The server decides each tool call individually. From the tool, its input, and the session content so far, it judges whether the call is safe to execute or high-risk: a safe call evaluates to allow, and a high-risk call evaluates to deny. A call the server cannot judge evaluates to ask or, for some causes, to deny (for example, when the organization is out of credits or has reached a spend limit).

        - `BetaManagedAgentsGrepToolConfig object`

          Configuration for the grep tool.

          - `type: "grep"`

          - `enabled: boolean`

          - `name: "grep"`

          - `permission_policy: BetaManagedAgentsAlwaysAllowPolicy or BetaManagedAgentsAlwaysAskPolicy or BetaManagedAgentsAutoPolicy`

            Permission policy for tool execution.

            - `BetaManagedAgentsAlwaysAllowPolicy object`

              Tool calls are automatically approved without user confirmation.

            - `BetaManagedAgentsAlwaysAskPolicy object`

              Tool calls require user confirmation before execution.

            - `BetaManagedAgentsAutoPolicy object`

              The server decides each tool call individually. From the tool, its input, and the session content so far, it judges whether the call is safe to execute or high-risk: a safe call evaluates to allow, and a high-risk call evaluates to deny. A call the server cannot judge evaluates to ask or, for some causes, to deny (for example, when the organization is out of credits or has reached a spend limit).

        - `BetaManagedAgentsWebFetchToolConfig object`

          Configuration for the web_fetch tool.

          - `type: "web_fetch"`

          - `enabled: boolean`

          - `name: "web_fetch"`

          - `permission_policy: BetaManagedAgentsAlwaysAllowPolicy or BetaManagedAgentsAlwaysAskPolicy or BetaManagedAgentsAutoPolicy`

            Permission policy for tool execution.

            - `BetaManagedAgentsAlwaysAllowPolicy object`

              Tool calls are automatically approved without user confirmation.

            - `BetaManagedAgentsAlwaysAskPolicy object`

              Tool calls require user confirmation before execution.

            - `BetaManagedAgentsAutoPolicy object`

              The server decides each tool call individually. From the tool, its input, and the session content so far, it judges whether the call is safe to execute or high-risk: a safe call evaluates to allow, and a high-risk call evaluates to deny. A call the server cannot judge evaluates to ask or, for some causes, to deny (for example, when the organization is out of credits or has reached a spend limit).

          - `url_sources: BetaManagedAgentsWebFetchURLSources or null`

            Which sources contribute URLs the tool may fetch, always in the object form. Null when not set, which allows every source.

            - `client_tool_results: BetaManagedAgentsWebFetchURLSourceToolFilter or null`

              Which custom tools' results contribute URLs that may be fetched. Null when not set, which allows every custom tool's results.

              - `BetaManagedAgentsWebFetchURLSourceAll object`

                Every URL from this source may be fetched. This is the default.

                - `type: "all"`

              - `BetaManagedAgentsWebFetchURLSourceNone object`

                This source contributes no URLs that may be fetched.

                - `type: "none"`

              - `BetaManagedAgentsWebFetchURLSourceOnly object`

                Only the named tools' results contribute URLs that may be fetched.

                - `type: "only"`

                - `tools: array of BetaManagedAgentsWebFetchURLSourceToolReference`

                  The tools whose results contribute. Between 1 and 128 entries, each with a different name. An empty list is rejected; use "none" to allow no tool's results.

                  - `type: "tool_reference"`

                    Must be "tool_reference".

                  - `name: string`

                    Name of the tool. Matched exactly; the comparison is case-sensitive.

                    minLength: 1, maxLength: 128

              - `BetaManagedAgentsWebFetchURLSourceExcept object`

                Every tool's results contribute URLs that may be fetched, except the named tools' results.

                - `type: "except"`

                - `tools: array of BetaManagedAgentsWebFetchURLSourceToolReference`

                  The tools whose results do not contribute. Between 1 and 128 entries, each with a different name. An empty list is rejected; use "all" to include every tool's results.

                  - `type: "tool_reference"`

                    Must be "tool_reference".

                  - `name: string`

                    Name of the tool. Matched exactly; the comparison is case-sensitive.

                    minLength: 1, maxLength: 128

            - `server_tool_results: BetaManagedAgentsWebFetchURLSourceToolFilter or null`

              Which of the web_search and web_fetch tools' results contribute URLs that may be fetched. Null when not set, which allows both.

            - `user_input: BetaManagedAgentsWebFetchURLSourceUserInput or null`

              Whether URLs in the text of user messages may be fetched. Null when not set, which allows them.

              - `BetaManagedAgentsWebFetchURLSourceAll object`

                Every URL from this source may be fetched. This is the default.

              - `BetaManagedAgentsWebFetchURLSourceNone object`

                This source contributes no URLs that may be fetched.

          - `allowed_domains: optional array of string`

          - `blocked_domains: optional array of string`

          - `max_content_tokens: optional number or null`

            format: int32

        - `BetaManagedAgentsWebSearchToolConfig object`

          Configuration for the web_search tool.

          - `type: "web_search"`

          - `enabled: boolean`

          - `name: "web_search"`

          - `permission_policy: BetaManagedAgentsAlwaysAllowPolicy or BetaManagedAgentsAlwaysAskPolicy or BetaManagedAgentsAutoPolicy`

            Permission policy for tool execution.

            - `BetaManagedAgentsAlwaysAllowPolicy object`

              Tool calls are automatically approved without user confirmation.

            - `BetaManagedAgentsAlwaysAskPolicy object`

              Tool calls require user confirmation before execution.

            - `BetaManagedAgentsAutoPolicy object`

              The server decides each tool call individually. From the tool, its input, and the session content so far, it judges whether the call is safe to execute or high-risk: a safe call evaluates to allow, and a high-risk call evaluates to deny. A call the server cannot judge evaluates to ask or, for some causes, to deny (for example, when the organization is out of credits or has reached a spend limit).

          - `allowed_domains: optional array of string`

          - `blocked_domains: optional array of string`

          - `user_location: optional BetaManagedAgentsUserLocation or null`

            Approximate user location for search result localization.

            - `type: "approximate"`

              Location precision. Only "approximate" is supported.

            - `city: optional string or null`

              City name.

              minLength: 1, maxLength: 255

            - `country: optional string or null`

              Two-letter ISO 3166-1 country code, uppercase.

              pattern: ^[A-Z]{2}$

            - `region: optional string or null`

              Region or state name.

              minLength: 1, maxLength: 255

            - `timezone: optional string or null`

              IANA timezone identifier, e.g. "America/Los_Angeles".

              minLength: 1, maxLength: 255

      - `default_config: BetaManagedAgentsAgentToolsetDefaultConfig`

        Resolved default configuration for agent tools.

        - `enabled: boolean`

        - `permission_policy: BetaManagedAgentsAlwaysAllowPolicy or BetaManagedAgentsAlwaysAskPolicy or BetaManagedAgentsAutoPolicy`

          Permission policy for tool execution.

          - `BetaManagedAgentsAlwaysAllowPolicy object`

            Tool calls are automatically approved without user confirmation.

          - `BetaManagedAgentsAlwaysAskPolicy object`

            Tool calls require user confirmation before execution.

          - `BetaManagedAgentsAutoPolicy object`

            The server decides each tool call individually. Based on the tool, its input, and the session content so far, it judges whether the call is safe to execute or high-risk: a safe call evaluates to allow, and a high-risk call evaluates to deny. A call the server cannot judge evaluates to ask or, for some causes, to deny (for example, when the organization is out of credits or has reached a spend limit).

    - `BetaManagedAgentsMCPToolset object`

      - `type: "mcp_toolset"`

      - `configs: array of BetaManagedAgentsMCPToolConfig`

        - `enabled: boolean`

        - `name: string`

        - `permission_policy: BetaManagedAgentsAlwaysAllowPolicy or BetaManagedAgentsAlwaysAskPolicy or BetaManagedAgentsAutoPolicy`

          Permission policy for tool execution.

          - `BetaManagedAgentsAlwaysAllowPolicy object`

            Tool calls are automatically approved without user confirmation.

          - `BetaManagedAgentsAlwaysAskPolicy object`

            Tool calls require user confirmation before execution.

          - `BetaManagedAgentsAutoPolicy object`

            The server decides each tool call individually. Based on the tool, its input, and the session content so far, it judges whether the call is safe to execute or high-risk: a safe call evaluates to allow, and a high-risk call evaluates to deny. A call the server cannot judge evaluates to ask or, for some causes, to deny (for example, when the organization is out of credits or has reached a spend limit).

      - `default_config: BetaManagedAgentsMCPToolsetDefaultConfig`

        Resolved default configuration for all tools from an MCP server.

        - `enabled: boolean`

        - `permission_policy: BetaManagedAgentsAlwaysAllowPolicy or BetaManagedAgentsAlwaysAskPolicy or BetaManagedAgentsAutoPolicy`

          Permission policy for tool execution.

          - `BetaManagedAgentsAlwaysAllowPolicy object`

            Tool calls are automatically approved without user confirmation.

          - `BetaManagedAgentsAlwaysAskPolicy object`

            Tool calls require user confirmation before execution.

          - `BetaManagedAgentsAutoPolicy object`

            The server decides each tool call individually. Based on the tool, its input, and the session content so far, it judges whether the call is safe to execute or high-risk: a safe call evaluates to allow, and a high-risk call evaluates to deny. A call the server cannot judge evaluates to ask or, for some causes, to deny (for example, when the organization is out of credits or has reached a spend limit).

      - `mcp_server_name: string`

    - `BetaManagedAgentsCustomTool object`

      A custom tool as returned in API responses.

      - `type: "custom"`

      - `description: string`

      - `input_schema: BetaManagedAgentsCustomToolInputSchema`

        JSON Schema for custom tool input parameters.

        - `type: "object"`

        - `properties: optional map[unknown] or null`

        - `required: optional array of string or null`

      - `name: string`

      - `permission_policy: optional BetaManagedAgentsAlwaysAllowPolicy or BetaManagedAgentsAlwaysAskPolicy or BetaManagedAgentsAutoPolicy`

        Permission policy for this tool. May be absent if none was set, in which case always_allow applies.

        - `BetaManagedAgentsAlwaysAllowPolicy object`

          Tool calls are automatically approved without user confirmation.

        - `BetaManagedAgentsAlwaysAskPolicy object`

          Tool calls require user confirmation before execution.

        - `BetaManagedAgentsAutoPolicy object`

          The server decides each tool call individually. Based on the tool, its input, and the session content so far, it judges whether the call is safe to execute or high-risk: a safe call evaluates to allow, and a high-risk call evaluates to deny. A call the server cannot judge evaluates to ask or, for some causes, to deny (for example, when the organization is out of credits or has reached a spend limit).

  - `updated_at: string`

    A timestamp in RFC 3339 format.

    format: date-time

  - `version: number`

    The agent's current version. Starts at 1 and increments when the agent is modified.

    format: int32
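
The three `permission_policy` variants can be summarized as a small decision table. This is a minimal local sketch of the documented outcomes, not the server's logic. The `policy_outcome` helper is hypothetical, and the judgment and cause labels (`safe`, `high_risk`, `out_of_credits`, `spend_limit`) are illustrative names rather than API values.

```bash
# Hypothetical helper; the real decision is made server-side.
# Usage: policy_outcome POLICY [JUDGMENT] [CAUSE]
# The JUDGMENT/CAUSE labels are illustrative names.
policy_outcome() {
  # An empty POLICY falls back to always_allow, as documented for custom tools.
  case "${1:-always_allow}" in
    always_allow) echo allow ;;
    always_ask) echo ask ;;
    auto)
      case "${2:-}" in
        safe) echo allow ;;
        high_risk) echo deny ;;
        *)
          # No judgment reached: ask, except for causes that lead to deny.
          case "${3:-}" in
            out_of_credits | spend_limit) echo deny ;;
            *) echo ask ;;
          esac
          ;;
      esac
      ;;
    *)
      echo "unknown policy: $1" >&2
      return 1
      ;;
  esac
}

policy_outcome auto high_risk          # deny
policy_outcome auto none spend_limit   # deny
policy_outcome ""                      # allow
```

The two causes shown are only the examples named above; other causes may also evaluate to deny.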

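The `user_location` constraints listed for the web_search tool (1 to 255 characters for text fields, `^[A-Z]{2}$` for `country`) can be checked locally. The following is a minimal sketch: the helper names and sample values are hypothetical, it fills in all four optional fields, and it assumes the inputs contain no characters that need JSON escaping.

```bash
# Hypothetical helper: enforces minLength 1 and maxLength 255.
valid_text() { [ "${#1}" -ge 1 ] && [ "${#1}" -le 255 ]; }

# Hypothetical helper: enforces the pattern only, not ISO 3166-1 membership.
valid_country() { printf '%s\n' "$1" | LC_ALL=C grep -Eq '^[A-Z]{2}$'; }

# Hypothetical helper. Usage: user_location_json CITY COUNTRY REGION TIMEZONE
# ASSUMPTION: arguments contain no quotes, backslashes, or control characters.
user_location_json() {
  if valid_text "$1" && valid_country "$2" && valid_text "$3" && valid_text "$4"; then
    printf '{"type":"approximate","city":"%s","country":"%s","region":"%s","timezone":"%s"}\n' \
      "$1" "$2" "$3" "$4"
  else
    return 1
  fi
}

user_location_json "Los Angeles" US California America/Los_Angeles
```

A lowercase code such as `us` fails the pattern, so the helper prints nothing and returns a nonzero status.
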
## Example

```bash
curl https://api.anthropic.com/v1/agents \
    -H 'Content-Type: application/json' \
    -H 'anthropic-version: 2026-10-21' \
    -H 'anthropic-beta: managed-agents-2026-04-01' \
    -H "Authorization: Bearer $ANTHROPIC_API_KEY" \
    -d '{
          "model": {
            "id": "claude-opus-5-5",
            "effort": "high",
            "speed": "standard"
          },
          "name": "My First Agent",
          "description": "A general-purpose starter agent.",
          "metadata": {
            "foo": "bar"
          },
          "multiagent": {
            "type": "multiagent_20261001",
            "workflows": {
              "type": "enabled"
            }
          },
          "system": "You are a general-purpose agent that can research, write code, run commands, and use connected tools to complete the user'\''s task end to end.",
          "tools": [
            {
              "type": "agent_toolset_20260401"
            }
          ]
        }'
```
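
The `'\''` sequence in the `system` string is only needed because the body is single-quoted. One way to avoid it is to send the same body from a quoted heredoc on standard input. This is a sketch; the `agent_body` and `create_agent` function names are hypothetical, and the URL, headers, and fields are copied from the request above.

```bash
# Hypothetical helper: prints the request body. Quoting 'JSON' disables
# shell expansion, so apostrophes need no escaping.
agent_body() {
  cat <<'JSON'
{
  "model": {"id": "claude-opus-5-5", "effort": "high", "speed": "standard"},
  "name": "My First Agent",
  "description": "A general-purpose starter agent.",
  "metadata": {"foo": "bar"},
  "multiagent": {"type": "multiagent_20261001", "workflows": {"type": "enabled"}},
  "system": "You are a general-purpose agent that can research, write code, run commands, and use connected tools to complete the user's task end to end.",
  "tools": [{"type": "agent_toolset_20260401"}]
}
JSON
}

# Hypothetical helper: posts the body; "@-" tells curl to read it from stdin.
create_agent() {
  agent_body | curl --silent --show-error --fail https://api.anthropic.com/v1/agents \
    -H 'Content-Type: application/json' \
    -H 'anthropic-version: 2026-10-21' \
    -H 'anthropic-beta: managed-agents-2026-04-01' \
    -H "Authorization: Bearer $ANTHROPIC_API_KEY" \
    --data-binary @-
}
```

Running `create_agent > response.json` saves the response; `--fail` makes curl exit with a nonzero status on HTTP 400 and above.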

### Response (200)

```json
{
  "id": "agent_011CZkYpogX7uDKUyvBTophP",
  "archived_at": null,
  "created_at": "2026-03-15T10:00:00Z",
  "description": "A general-purpose starter agent.",
  "execution_identity": {
    "type": "service_account"
  },
  "mcp_servers": [
    {
      "name": "example-mcp",
      "type": "url",
      "url": "https://example-server.modelcontextprotocol.io/sse"
    }
  ],
  "metadata": {
    "foo": "bar"
  },
  "model": {
    "id": "claude-opus-5-5",
    "effort": {
      "type": "low"
    },
    "inference_geo": "inference_geo",
    "speed": "standard"
  },
  "multiagent": null,
  "name": "My First Agent",
  "skills": [
    {
      "skill_id": "xlsx",
      "type": "anthropic",
      "version": "1"
    },
    {
      "skill_id": "skill_011CZkZFNu9hAbo3jZPRgTmx",
      "type": "custom",
      "version": "2"
    }
  ],
  "system": "You are a general-purpose agent that can research, write code, run commands, and use connected tools to complete the user's task end to end.",
  "tools": [
    {
      "configs": [],
      "default_config": {
        "enabled": true,
        "permission_policy": {
          "type": "always_ask"
        }
      },
      "type": "agent_toolset_20260401"
    }
  ],
  "type": "agent",
  "updated_at": "2026-03-15T10:00:00Z",
  "version": 1
}
```
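
To confirm what was created, a script can read the agent ID, version, and permission policy of each `tools` entry from the response. This is a minimal sketch, assuming `jq` is installed; the `summarize_agent` name is hypothetical. It reports `default_config` for toolsets and ignores per-tool entries in `configs`.

```bash
# Hypothetical helper: reads an agent response on stdin. ASSUMPTION: jq is installed.
summarize_agent() {
  jq -r '
    # Custom tools carry their own policy; absent means always_allow.
    # Toolsets expose a resolved policy under default_config.
    def policy:
      if .type == "custom" then (.permission_policy.type // "always_allow")
      else .default_config.permission_policy.type
      end;
    "\(.id) v\(.version)",
    (.tools[] | "\(.name // .mcp_server_name // .type): \(policy)")
  '
}
```

With the response above saved as `response.json` (a hypothetical file name), `summarize_agent < response.json` prints `agent_011CZkYpogX7uDKUyvBTophP v1` followed by `agent_toolset_20260401: always_ask`.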

## Example (Claude Platform on AWS)

```bash
curl "https://aws-external-anthropic.$AWS_REGION.api.aws/v1/agents" \
    -H 'Content-Type: application/json' \
    -H 'anthropic-version: 2026-10-21' \
    -H 'anthropic-beta: managed-agents-2026-04-01' \
    --aws-sigv4 "aws:amz:$AWS_REGION:aws-external-anthropic" \
    --user "$AWS_ACCESS_KEY_ID:$AWS_SECRET_ACCESS_KEY" \
    -H "x-amz-security-token: $AWS_SESSION_TOKEN" \
    -H "anthropic-workspace-id: $ANTHROPIC_AWS_WORKSPACE_ID" \
    -d '{
          "model": {
            "id": "claude-opus-5-5",
            "effort": "high",
            "speed": "standard"
          },
          "name": "My First Agent",
          "description": "A general-purpose starter agent.",
          "metadata": {
            "foo": "bar"
          },
          "multiagent": {
            "type": "multiagent_20261001",
            "workflows": {
              "type": "enabled"
            }
          },
          "system": "You are a general-purpose agent that can research, write code, run commands, and use connected tools to complete the user'\''s task end to end.",
          "tools": [
            {
              "type": "agent_toolset_20260401"
            }
          ]
        }'
```
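
This is a sketch of a reusable script. It needs curl version 7.75.0 or later (required for `--aws-sigv4`). The `create_agent_aws` name and the body file argument are hypothetical.

```bash
# Hypothetical helper. Usage: create_agent_aws BODY_FILE
create_agent_aws() {
  body_file=$1
  # Reuse the positional parameters as the curl argument list.
  set -- \
    -H 'Content-Type: application/json' \
    -H 'anthropic-version: 2026-10-21' \
    -H 'anthropic-beta: managed-agents-2026-04-01' \
    --aws-sigv4 "aws:amz:$AWS_REGION:aws-external-anthropic" \
    --user "$AWS_ACCESS_KEY_ID:$AWS_SECRET_ACCESS_KEY" \
    -H "x-amz-security-token: $AWS_SESSION_TOKEN" \
    -H "anthropic-workspace-id: $ANTHROPIC_AWS_WORKSPACE_ID"
  curl "https://aws-external-anthropic.$AWS_REGION.api.aws/v1/agents" \
    "$@" --data-binary "@$body_file"
}
```

For example, `create_agent_aws agent.json` sends the JSON body stored in `agent.json`.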

## Example (Google Cloud, Anthropic managed)

```bash
curl "https://claude.googleapis.com/v1/projects/$ANTHROPIC_GOOGLE_CLOUD_PROJECT/locations/global/workspaces/$ANTHROPIC_GOOGLE_CLOUD_WORKSPACE_ID/invoke/v1/agents" \
    -H 'Content-Type: application/json' \
    -H 'anthropic-version: 2026-10-21' \
    -H 'anthropic-beta: managed-agents-2026-04-01' \
    -H "Authorization: Bearer $(gcloud auth application-default print-access-token)" \
    -d '{
          "model": {
            "id": "claude-opus-5-5",
            "effort": "high",
            "speed": "standard"
          },
          "name": "My First Agent",
          "description": "A general-purpose starter agent.",
          "metadata": {
            "foo": "bar"
          },
          "multiagent": {
            "type": "multiagent_20261001",
            "workflows": {
              "type": "enabled"
            }
          },
          "system": "You are a general-purpose agent that can research, write code, run commands, and use connected tools to complete the user'\''s task end to end.",
          "tools": [
            {
              "type": "agent_toolset_20260401"
            }
          ]
        }'
```
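
Because the project and workspace IDs are part of the URL path, an unset variable produces a malformed URL rather than a clear error. The following sketch fails early in that case and also stops if `gcloud` cannot return a token. It assumes Application Default Credentials are already configured; the `create_agent_gcp` name and the body file argument are hypothetical.

```bash
# Hypothetical helper. Usage: create_agent_gcp BODY_FILE
# The body runs in a subshell, so a failed check does not exit the caller's shell.
create_agent_gcp() (
  : "${ANTHROPIC_GOOGLE_CLOUD_PROJECT:?is not set}"
  : "${ANTHROPIC_GOOGLE_CLOUD_WORKSPACE_ID:?is not set}"

  # ASSUMPTION: Application Default Credentials are already configured.
  token=$(gcloud auth application-default print-access-token) || exit 1

  base="https://claude.googleapis.com/v1/projects/$ANTHROPIC_GOOGLE_CLOUD_PROJECT"
  curl "$base/locations/global/workspaces/$ANTHROPIC_GOOGLE_CLOUD_WORKSPACE_ID/invoke/v1/agents" \
    -H 'Content-Type: application/json' \
    -H 'anthropic-version: 2026-10-21' \
    -H 'anthropic-beta: managed-agents-2026-04-01' \
    -H "Authorization: Bearer $token" \
    --data-binary "@$1"
)
```

Access tokens are short-lived, so the helper requests one on each call instead of caching it.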