---
title: Create Bundle
url: https://platform.claude.com/docs/en/api/beta/organization/claude_tag/bundles/create
---

# Create Bundle

**POST** `/v1/organizations/claude_tag/bundles`

Create a Bundle. The new Bundle grants no access and is not attached to anything.

Two Bundles can have the same `display_name`, so sending the same request twice creates two Bundles. After a timeout or a 5xx error, the Bundle may already have been created: wait briefly, then list the Bundles before you send the request again.

The request fails with HTTP status 400 (`bundle_limit_exceeded`) if the organization already has 400 or more Bundles.

## Headers

- `"anthropic-version": optional string`

  The version of the Claude API you want to use.

  Read more about [versioning and the version history](https://platform.claude.com/docs/en/api/versioning?sdk=http).

- `"anthropic-beta": optional array of AnthropicBeta`

  Although this header is listed as optional, this endpoint is in beta, so requests must send `experimental-claude-tag-2026-10-21` in it.

  - `string`

  - `"computer-use-2024-10-22"`

  - `"computer-use-2025-01-24"`

  - `"output-128k-2025-02-19"`

  - `"mcp-client-2025-04-04"`

  - `"mcp-client-2025-11-20"`

  - `"dev-full-thinking-2025-05-14"`

  - `"interleaved-thinking-2025-05-14"`

  - `"code-execution-2025-05-22"`

  - `"context-1m-2025-08-07"`

  - `"context-management-2025-06-27"`

  - `"model-context-window-exceeded-2025-08-26"`

  - `"fast-mode-2026-02-01"`

  - `"output-300k-2026-03-24"`

  - `"user-profiles-2026-03-24"`

  - `"user-profiles-2026-08-18"`

  - `"user-profiles-2026-09-04"`

  - `"advisor-tool-2026-03-01"`

  - `"managed-agents-2026-04-01"`

  - `"dreaming-2026-04-21"`

  - `"thinking-token-count-2026-05-13"`

  - `"server-side-fallback-2026-06-01"`

  - `"server-side-fallback-2026-07-01"`

  - `"fallback-credit-2026-06-01"`

  - `"fallback-credit-2026-07-01"`

  - `"agent-memory-2026-07-22"`

  - `"mid-conversation-tool-changes-2026-07-01"`

  - `"compact-2026-01-12"`

  - `"computer-use-2025-11-24"`

  - `"mcp-tunnels-2026-06-22"`

  - `"structured-outputs-2025-11-13"`

  - `"task-budgets-2026-03-13"`

  - `"thinking-display-updates-2026-08-18"`

  - `"mid-conversation-output-config-2026-07-01"`

  - `"thinking-binding-controls-2026-08-01"`

  - `"mid-conversation-system-clear-at-2026-08-21"`

  - `"compact-2026-09-04"`

  - `"inline-tools-2026-09-15"`

  - `"mcp-client-2026-09-15"`

  - `"ce-plugins-2026-09-01"`

  - `"spend-limit-reads-2026-09-26"`

  - `"telemetry-destinations-2026-08-11"`

  - `"webhooks-2026-10-07"`

  - `"admin-user-sign-out-2026-10-08"`

  - `"message-threads-2026-08-12"`

  - `"analytics-usage-cost-2026-08-24"`

  - `"experimental-claude-tag-2026-10-21"`

  - `"admin-ip-allowlist-2026-10-22"`

  - `"ce-claude-code-managed-settings-2026-10-06"`

  - `"ce-connectors-2026-09-16"`

  - `"ce-project-tags-2026-10-09"`

  - `"efs-2026-10-01"`

  - `"google-managed-data-controls-2026-09-01"`

  - `"mcp-client-2026-11-21"`

  - `"platform-efs-attestation-2026-11-05"`

  - `"resumption-2026-10-08"`

  - `"thinking-display-titles-2026-12-01"`

  - `"user-profiles-billing-2026-10-01"`
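
Because `anthropic-beta` takes an array, a small helper can make sure the required value is always present. This is a minimal sketch: `beta_header` is a hypothetical name, and it assumes that several values are sent as one comma-separated header.

```bash
# Hypothetical helper: print an anthropic-beta header that always starts with the required value.
beta_header() {
  required='experimental-claude-tag-2026-10-21'
  value=$required
  for beta in "$@"; do
    # Skip the required value if the caller passes it again.
    if [ "$beta" != "$required" ]; then
      value="$value,$beta" # Assumption: multiple values are comma-separated.
    fi
  done
  printf 'anthropic-beta: %s\n' "$value"
}

beta_header # anthropic-beta: experimental-claude-tag-2026-10-21
```

The output can be passed to curl as `-H "$(beta_header)"`.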

## Body parameters

- `display_name: string`

  The Bundle's name: a single line of up to 200 bytes (UTF-8) that is not blank. Another Bundle can have the same name.

- `description: optional string or null`

  What the Bundle is for, up to 2,000 bytes (UTF-8). Leading and trailing white space is removed. If null or blank, the Bundle has no description.

- `instructions: optional string or null`

  Instructions for Claude, up to 10,000 bytes (UTF-8), added to the instructions of every session that can use the Bundle. If null or empty, the Bundle has no instructions.
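
The limits above count UTF-8 bytes, not characters, so a client-side check has to measure bytes. A minimal sketch follows; `byte_len` and `validate_bundle_fields` are hypothetical names. It measures `description` before trimming, which is a conservative assumption because this page does not say whether the limit applies before or after white space is removed.

```bash
# Hypothetical helper: print the length of a string in bytes.
byte_len() {
  printf '%s' "$1" | wc -c | tr -d ' '
}

# Hypothetical helper: check display_name, description, and instructions against the limits.
validate_bundle_fields() {
  name=$1
  description=${2-}
  instructions=${3-}

  # display_name must contain at least one character that is not white space.
  case $name in
    *[![:space:]]*) ;;
    *) echo 'display_name must not be blank' >&2; return 1 ;;
  esac
  # wc -l counts newline characters, so a single line has zero.
  if [ "$(printf '%s' "$name" | wc -l | tr -d ' ')" -ne 0 ]; then
    echo 'display_name must be a single line' >&2; return 1
  fi
  if [ "$(byte_len "$name")" -gt 200 ]; then
    echo 'display_name exceeds 200 bytes' >&2; return 1
  fi
  # Assumption: measure the description before trimming, which is the stricter reading.
  if [ "$(byte_len "$description")" -gt 2000 ]; then
    echo 'description exceeds 2,000 bytes' >&2; return 1
  fi
  if [ "$(byte_len "$instructions")" -gt 10000 ]; then
    echo 'instructions exceeds 10,000 bytes' >&2; return 1
  fi
  return 0
}

byte_len 'café' # 5: four characters, but é takes two bytes in UTF-8
```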

## Returns

- `BetaClaudeTagBundle object`

  A named set of resources that Claude can access in a Slack channel or a Slack workspace: connectors, Plugins, repositories, credentials, and domains. You can create and edit a Bundle in claude.ai or through this API, but you can change its connectors or delete it only in claude.ai.

  - `type: "bundle"`

  - `id: string`

    The Bundle's identifier. Starts with `capp_`.

  - `created_at: string`

    Time the Bundle was created.

    format: date-time

  - `description: string or null`

    What the Bundle is for. Null when it has none.

  - `display_name: string`

    The Bundle's name. Always set.

  - `instructions: string or null`

    Instructions for Claude, added to the instructions of every session that can use the Bundle. Null when it has none.

  - `updated_at: string`

    Time of the last change to the Bundle.

    format: date-time

## Errors

In addition to the codes listed here, any method can return the general [HTTP errors](https://platform.claude.com/docs/en/api/errors?sdk=http).

Each code below is the value of `error.details.error_code` in the response body.

- `bundle_limit_exceeded` (HTTP status 400)

  The organization has reached the limit of 400 Bundles.

- `cmek_not_ruled_out` (HTTP status 400)

  The request is not supported for an organization that may use customer-managed encryption keys.

- `cmek_operation_unsupported` (HTTP status 400)

  The request is not supported for an organization that uses customer-managed encryption keys.

- `api_key_scope_missing` (HTTP status 403)

  The API key lacks the scope the request needs: `read:claude_tag` for a read, `write:claude_tag` for a change.

- `claude_tag_writes_not_enabled` (HTTP status 403)

  Changes through the Claude Tag API are not enabled for the organization.

- `compliance_configuration_restricted` (HTTP status 403)

  The organization's compliance configuration does not let Claude Tag store anything new.

- `organization_level_scoped_api_key_required` (HTTP status 403)

  The credential is not a scoped API key that is bound at the organization level.

- `remote_sessions_not_enabled` (HTTP status 403)

  Remote sessions are not enabled for the organization.
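
Several of these codes share an HTTP status, so a client needs `error_code` to tell them apart. The sketch below reads the code from a response body and suggests a next step. The name `explain_error`, the suggested steps, and the sample body are illustrative; the sample shows only the `error.details.error_code` path, and a real body may carry more fields.

```bash
# Hypothetical helper: read an error response on stdin and print a suggested next step.
explain_error() {
  # Join the lines, then capture the string value of "error_code".
  code=$(tr -d '\n' |
    sed -n 's/.*"error_code"[[:space:]]*:[[:space:]]*"\([^"]*\)".*/\1/p')

  case $code in
    bundle_limit_exceeded)
      echo 'Delete unused Bundles in claude.ai, then try again.' ;;
    cmek_not_ruled_out | cmek_operation_unsupported)
      echo 'Not supported with customer-managed encryption keys.' ;;
    api_key_scope_missing)
      echo 'Use an API key with the write:claude_tag scope.' ;;
    organization_level_scoped_api_key_required)
      echo 'Use a scoped API key bound at the organization level.' ;;
    claude_tag_writes_not_enabled | compliance_configuration_restricted | remote_sessions_not_enabled)
      echo 'Blocked by an organization setting.' ;;
    *)
      echo 'See the general HTTP errors.' ;;
  esac
}

# Assumption: a trimmed sample body that shows only the error_code path.
echo '{"error": {"details": {"error_code": "api_key_scope_missing"}}}' | explain_error
# Use an API key with the write:claude_tag scope.
```

The `sed` match keeps the sketch free of dependencies. A JSON parser is more robust, for example `jq -r '.error.details.error_code'`.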

## Example

```bash
curl https://api.anthropic.com/v1/organizations/claude_tag/bundles \
    -H 'Content-Type: application/json' \
    -H 'anthropic-version: 2026-10-21' \
    -H 'anthropic-beta: experimental-claude-tag-2026-10-21' \
    -H "Authorization: Bearer $ANTHROPIC_API_KEY" \
    -d '{
          "display_name": "display_name"
        }'
```

### Response (200)

```json
{
  "id": "id",
  "created_at": "2019-12-27T18:11:19.117Z",
  "description": "description",
  "display_name": "display_name",
  "instructions": "instructions",
  "type": "bundle",
  "updated_at": "2019-12-27T18:11:19.117Z"
}
```
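
The request above sends only the required field. A sketch that also sends `description` and `instructions` and prints the new Bundle's `id` could look like this. The name `create_support_bundle` and the field values are made up for illustration. The sketch relies on real identifiers starting with `capp_`, unlike the `"id"` placeholder in the sample response.

```bash
# Hypothetical helper: create a Bundle with all three fields and print its id.
create_support_bundle() {
  # Illustrative field values.
  body='{
    "display_name": "Support",
    "description": "Access for the support team.",
    "instructions": "Keep answers short."
  }'

  # --fail makes curl exit with an error on HTTP status 400 or above.
  response=$(curl --silent --show-error --fail \
    https://api.anthropic.com/v1/organizations/claude_tag/bundles \
    -H 'Content-Type: application/json' \
    -H 'anthropic-version: 2026-10-21' \
    -H 'anthropic-beta: experimental-claude-tag-2026-10-21' \
    -H "Authorization: Bearer $ANTHROPIC_API_KEY" \
    -d "$body") || return 1

  # Capture the "id" value only if it starts with capp_.
  id=$(printf '%s' "$response" | tr -d '\n' |
    sed -n 's/.*"id"[[:space:]]*:[[:space:]]*"\(capp_[^"]*\)".*/\1/p')
  if [ -z "$id" ]; then
    echo 'no Bundle id in the response' >&2
    return 1
  fi
  printf '%s\n' "$id"
}
```

Call it as `bundle_id=$(create_support_bundle)` and keep the `id`: unlike `display_name`, it tells two Bundles with the same name apart.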