---
title: Create Bundle Credential
url: https://platform.claude.com/docs/en/api/beta/organization/claude_tag/bundles/credentials/create
---

# Create Bundle Credential

**POST** `/v1/organizations/claude_tag/bundles/{bundle_id}/credentials`

Add a credential to a Bundle. Sessions that use the Bundle can then reach the credential's hosts and paths with any HTTP method, and Claude Tag adds the credential to those requests. In an Anthropic-hosted environment, this does not apply to Claude's fetch tool, or to API requests and Git operations on GitHub.

The API does not test the secret against the service, and no response returns it. The request is safe to resend after a timeout or a 5xx response: the retry returns 409 if the earlier attempt stored the credential.
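
A minimal sketch of that retry behavior follows. The `create_credential` name, the three attempts, the 30-second timeout, and the backoff are illustrative choices, not part of the API. It also assumes that the 409 on a retry carries the `credential_already_exists` code, and that `BUNDLE_ID` and `ANTHROPIC_API_KEY` are set.

```bash
# Hypothetical helper: POST the JSON body in the file $1, resending after a failed transfer or a 5xx.
create_credential() {
  local attempt resp status body
  for attempt in 1 2 3; do # assumption: three attempts
    # -w appends the status code on its own line; a timeout or other transfer failure becomes 000.
    resp=$(curl -sS --max-time 30 -w '\n%{http_code}' \
      "https://api.anthropic.com/v1/organizations/claude_tag/bundles/$BUNDLE_ID/credentials" \
      -H 'Content-Type: application/json' \
      -H 'anthropic-version: 2026-10-21' \
      -H 'anthropic-beta: experimental-claude-tag-2026-10-21' \
      -H "Authorization: Bearer $ANTHROPIC_API_KEY" \
      --data-binary @"$1") || resp=000
    status=$(printf '%s\n' "$resp" | tail -n 1)
    body=$(printf '%s\n' "$resp" | sed '$d')
    case $status in
      2??) printf '%s\n' "$body"; return 0 ;;
      000|5??) sleep "$attempt"; continue ;; # wait 1, 2, then 3 seconds
      409)
        # Assumption: on a retry, this code means an earlier attempt stored the credential.
        if [ "$attempt" -gt 1 ] && printf '%s' "$body" | grep -q credential_already_exists; then
          echo 'credential already stored' >&2
          return 0
        fi ;;
    esac
    # Any other response is final: report it and stop.
    printf '%s\n' "$body" >&2
    return 1
  done
  return 1
}
```

Call it as `create_credential body.json`. A 409 on the first attempt counts as a failure, because no earlier attempt could have stored the credential. A 409 on a retry can also come from a credential that existed before the first attempt, so confirm what the Bundle holds if the difference matters.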

## Path parameters

- `bundle_id: string`

  The Bundle's identifier, starting with `capp_`.

## Headers

- `"anthropic-version": optional string`

  The version of the Claude API you want to use.

  Read more about [versioning and our version history](https://platform.claude.com/docs/en/api/versioning?sdk=http).

- `"anthropic-beta": optional array of AnthropicBeta`

  This endpoint is in beta: requests must send `experimental-claude-tag-2026-10-21` in this header.

  - `string`

  - `"computer-use-2024-10-22"`

  - `"computer-use-2025-01-24"`

  - `"output-128k-2025-02-19"`

  - `"mcp-client-2025-04-04"`

  - `"mcp-client-2025-11-20"`

  - `"dev-full-thinking-2025-05-14"`

  - `"interleaved-thinking-2025-05-14"`

  - `"code-execution-2025-05-22"`

  - `"context-1m-2025-08-07"`

  - `"context-management-2025-06-27"`

  - `"model-context-window-exceeded-2025-08-26"`

  - `"fast-mode-2026-02-01"`

  - `"output-300k-2026-03-24"`

  - `"user-profiles-2026-03-24"`

  - `"user-profiles-2026-08-18"`

  - `"user-profiles-2026-09-04"`

  - `"advisor-tool-2026-03-01"`

  - `"managed-agents-2026-04-01"`

  - `"dreaming-2026-04-21"`

  - `"thinking-token-count-2026-05-13"`

  - `"server-side-fallback-2026-06-01"`

  - `"server-side-fallback-2026-07-01"`

  - `"fallback-credit-2026-06-01"`

  - `"fallback-credit-2026-07-01"`

  - `"agent-memory-2026-07-22"`

  - `"mid-conversation-tool-changes-2026-07-01"`

  - `"compact-2026-01-12"`

  - `"computer-use-2025-11-24"`

  - `"mcp-tunnels-2026-06-22"`

  - `"structured-outputs-2025-11-13"`

  - `"task-budgets-2026-03-13"`

  - `"thinking-display-updates-2026-08-18"`

  - `"mid-conversation-output-config-2026-07-01"`

  - `"thinking-binding-controls-2026-08-01"`

  - `"mid-conversation-system-clear-at-2026-08-21"`

  - `"compact-2026-09-04"`

  - `"inline-tools-2026-09-15"`

  - `"mcp-client-2026-09-15"`

  - `"ce-plugins-2026-09-01"`

  - `"spend-limit-reads-2026-09-26"`

  - `"telemetry-destinations-2026-08-11"`

  - `"webhooks-2026-10-07"`

  - `"admin-user-sign-out-2026-10-08"`

  - `"message-threads-2026-08-12"`

  - `"analytics-usage-cost-2026-08-24"`

  - `"experimental-claude-tag-2026-10-21"`

  - `"admin-ip-allowlist-2026-10-22"`

  - `"ce-claude-code-managed-settings-2026-10-06"`

  - `"ce-connectors-2026-09-16"`

  - `"ce-project-tags-2026-10-09"`

  - `"efs-2026-10-01"`

  - `"google-managed-data-controls-2026-09-01"`

  - `"mcp-client-2026-11-21"`

  - `"platform-efs-attestation-2026-11-05"`

  - `"resumption-2026-10-08"`

  - `"thinking-display-titles-2026-12-01"`

  - `"user-profiles-billing-2026-10-01"`

## Body parameters

- `allowed_hosts: array of string`

  The hosts to send the credential to, 1 to 100 entries. Each entry is a hostname, or `*.` followed by a domain, which covers the hosts under that domain but not the domain itself.

- `auth: BetaClaudeTagBundleCredentialAuthParam`

  How the credential authenticates.

  - `BetaClaudeTagBundleCredentialBearerAuthParam object`

    Send fixed headers. Each replaces a header of the same name that the session sent.

    - `type: "bearer"`

    - `headers: array of BetaClaudeTagBundleCredentialHeaderParam`

      The headers to send, 1 to 16.

      - `name: string`

        An HTTP header name, up to 128 bytes.

      - `value: string`

        The header's full value, including any scheme, as in `Bearer sk_...`. Up to 8,192 bytes. Never returned.

  - `BetaClaudeTagBundleCredentialBasicAuthParam object`

    Send a username and password by HTTP Basic authentication.

    - `type: "basic"`

    - `password: string`

      The password, up to 8,192 bytes. It can be empty. Never returned.

    - `username: string`

      The username, 1 to 512 bytes. Never returned.

  - `BetaClaudeTagBundleCredentialGCPServiceAccountKeyAuthParam object`

    Send an access token that Claude Tag gets with a Google Cloud service-account key.

    - `type: "gcp_service_account_key"`

    - `key: string`

      The JSON key file of a Google Cloud service account. Never returned.

    - `scope: string`

      One or more OAuth scopes, separated by spaces.

    - `subject: optional string or null`

      The email address of the Google Workspace user to act as. If null, the credential acts as the service account itself.

  - `BetaClaudeTagBundleCredentialOAuth2JWTBearerAuthParam object`

    Send an access token that Claude Tag gets with a signed JWT (RFC 7523).

    - `type: "oauth2_jwt_bearer"`

    - `audience: string`

      The JWT's `aud` claim.

    - `issuer: string`

      The JWT's `iss` claim.

    - `private_key: string`

      An unencrypted RSA private key in PEM format. Never returned.

    - `token_endpoint: string`

      The HTTPS URL that exchanges the JWT for an access token.

    - `jwt_lifetime_seconds: optional number or null`

      How many seconds each JWT is valid, 1 to 3,600. Defaults to 300.

      format: int32

    - `scope: optional string or null`

      The JWT's `scope` claim. If null, the JWT omits this claim.

    - `subject: optional string or null`

      The JWT's `sub` claim. If null, the JWT omits this claim.

- `display_name: string`

  A single-line name, up to 255 characters.

- `path_prefixes: optional array of string or null`

  The path prefixes to send the credential to. Up to 8 entries of up to 128 bytes each, each starting with `/`. Null or an empty list allows every path.
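
Both `key` and `private_key` are strings, so a multi-line key file must be JSON-escaped before it goes into the body. The sketch below builds a body for each of those two `auth` types. The helper names, hosts, scope, endpoint, issuer, audience, and display names are illustrative assumptions, and the escaping assumes the file has no control characters other than line breaks.

```bash
# Hypothetical helper: print the file $1 as the contents of a JSON string.
# Escapes backslashes and double quotes, then turns each line break into \n.
# Assumption: the file has no tabs or other control characters.
json_escape_file() {
  sed -e 's/\\/\\\\/g' -e 's/"/\\"/g' -e 's/$/\\n/' "$1" | tr -d '\r\n'
}

# Hypothetical helper: body for a service-account key file ($1). Host and scope are examples.
gcp_body() {
  cat <<EOF
{
  "allowed_hosts": ["storage.googleapis.com"],
  "auth": {
    "type": "gcp_service_account_key",
    "key": "$(json_escape_file "$1")",
    "scope": "https://www.googleapis.com/auth/devstorage.read_only"
  },
  "display_name": "Cloud Storage reader"
}
EOF
}

# Hypothetical helper: body for an unencrypted RSA PEM key ($1). All URLs and claims are placeholders.
jwt_bearer_body() {
  cat <<EOF
{
  "allowed_hosts": ["api.example.com"],
  "auth": {
    "type": "oauth2_jwt_bearer",
    "audience": "https://auth.example.com",
    "issuer": "YOUR_CLIENT_ID",
    "private_key": "$(json_escape_file "$1")",
    "token_endpoint": "https://auth.example.com/oauth/token"
  },
  "display_name": "Example JWT bearer API",
  "path_prefixes": ["/api/v1/"]
}
EOF
}
```

For example, `gcp_body key.json > body.json` writes a body that `curl --data-binary @body.json` can send. The JWT body leaves out `jwt_lifetime_seconds`, so the default of 300 applies.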

## Returns

- `BetaClaudeTagBundleCredential object`

  A secret a Bundle holds for an outside service. Claude Tag adds it to the requests that a session sends to that service, and does not give it to the session.

  - `type: "bundle_credential"`

  - `id: string`

    The credential's identifier. Starts with `apc_`.

  - `allowed_hosts: array of string`

    The hosts the credential is sent to. An entry is a hostname, or `*.` followed by a domain, which covers the hosts under that domain and not the domain itself. Never empty.

  - `auth: BetaClaudeTagBundleCredentialAuth`

    How the credential authenticates.

    - `BetaClaudeTagBundleCredentialBearerAuth object`

      The credential sends fixed headers.

      - `type: "bearer"`

      - `headers: array of BetaClaudeTagBundleCredentialHeader`

        The headers it sends. Their values are never returned.

        - `name: string`

          The header's name.

    - `BetaClaudeTagBundleCredentialBasicAuth object`

      The credential sends a username and password by HTTP Basic authentication. Neither is returned.

      - `type: "basic"`

    - `BetaClaudeTagBundleCredentialAnthropicOIDCAuth object`

      A credential of the type `anthropic_oidc`, which is managed in claude.ai.

      - `type: "anthropic_oidc"`

    - `BetaClaudeTagBundleCredentialAWSSigV4Auth object`

      A credential of the type `aws_sigv4`, which is managed in claude.ai.

      - `type: "aws_sigv4"`

    - `BetaClaudeTagBundleCredentialBodyParamAuth object`

      A credential of the type `body_param`, which is managed in claude.ai.

      - `type: "body_param"`

    - `BetaClaudeTagBundleCredentialGCPServiceAccountKeyAuth object`

      An access token that Claude Tag gets with a Google Cloud service-account key.

      - `type: "gcp_service_account_key"`

      - `scope: string`

        The scope of its access tokens.

      - `subject: string or null`

        The email address of the Google Workspace user it acts as. Null when it acts as the service account.

    - `BetaClaudeTagBundleCredentialMCPOAuthAuth object`

      A credential of the type `mcp_oauth`, which is managed in claude.ai.

      - `type: "mcp_oauth"`

    - `BetaClaudeTagBundleCredentialOAuth2AuthorizationCodeAuth object`

      A credential of the type `oauth2_authorization_code`, which is managed in claude.ai.

      - `type: "oauth2_authorization_code"`

    - `BetaClaudeTagBundleCredentialOAuth2ClientCredentialsAuth object`

      A credential of the type `oauth2_client_credentials`, which is managed in claude.ai.

      - `type: "oauth2_client_credentials"`

    - `BetaClaudeTagBundleCredentialOAuth2JWTBearerAuth object`

      An access token that Claude Tag gets with a signed JWT (RFC 7523).

      - `type: "oauth2_jwt_bearer"`

      - `audience: string`

        The JWT's `aud` claim.

      - `issuer: string`

        The JWT's `iss` claim.

      - `jwt_lifetime_seconds: number`

        How many seconds each JWT is valid.

        format: int32

      - `scope: string or null`

        The JWT's `scope` claim. Null when it has none.

      - `subject: string or null`

        The JWT's `sub` claim. Null when it has none.

      - `token_endpoint: string`

        The URL that exchanges the JWT for an access token.

    - `BetaClaudeTagBundleCredentialGCPIAPAuth object`

      A credential of the type `gcp_iap`, which is managed in claude.ai.

      - `type: "gcp_iap"`

  - `bundle_id: string`

    The Bundle's identifier. Starts with `capp_`.

  - `created_at: string`

    Time the credential was created.

    format: date-time

  - `display_name: string`

    The credential's name. Always set.

  - `last_used_at: string or null`

    Time the credential was last sent. Null if it has never been sent. This value can lag behind the most recent use.

    format: date-time

  - `path_prefixes: array of string or null`

    The path prefixes the credential is sent to. Empty when every path is allowed. Null when `read_only` is true.

  - `read_only: boolean`

    True when this API cannot update or delete the credential. In that case, a person must change it in claude.ai.

  - `updated_at: string`

    Time of the last change to the credential.

    format: date-time
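
The `allowed_hosts` and `path_prefixes` rules can be sketched as two local checks. This is a reading of the field descriptions, not the service's matcher: the function names are hypothetical. A wildcard covers subdomains at any depth, and a prefix is a plain string prefix.

```bash
# Hypothetical check: does the allowed_hosts entry $1 cover the host $2?
host_matches() {
  local suffix
  case $1 in
    '*.'*)
      suffix=${1#?} # drop the "*", keeping ".domain"
      # Any depth of subdomain matches; the bare domain does not.
      case $2 in ?*"$suffix") return 0 ;; esac
      return 1 ;;
    *) [ "$1" = "$2" ] ;;
  esac
}

# Hypothetical check: does the path $1 start with one of the remaining arguments?
path_matches() {
  local path=$1 prefix
  shift
  if [ $# -eq 0 ]; then return 0; fi # no prefixes: every path is allowed
  for prefix in "$@"; do
    # Plain string prefix.
    case $path in "$prefix"*) return 0 ;; esac
  done
  return 1
}

host_matches '*.example.com' api.example.com && echo 'covered'   # prints "covered"
host_matches '*.example.com' example.com || echo 'not covered'   # prints "not covered"
path_matches /api/v1/invoices /api/v1/ && echo 'covered'         # prints "covered"
```

Under this reading, covering both a domain and its subdomains takes two entries, such as `example.com` and `*.example.com`, and a trailing `/` keeps `/api/v1/` from also covering `/api/v10`.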

## Errors

Any method can also return the general [HTTP errors](https://platform.claude.com/docs/en/api/errors?sdk=http).

Each code below is the value of `error.details.error_code` in the response body.

- `bundle_attachment_not_supported` (HTTP status 400)

  The Bundle has an attachment this API does not support editing, so the Bundle can be changed only in claude.ai.

- `bundle_on_call` (HTTP status 400)

  This Bundle is managed in claude.ai and can't be changed through the API.

- `cmek_not_ruled_out` (HTTP status 400)

  The request is not supported for an organization that may use customer-managed encryption keys.

- `cmek_operation_unsupported` (HTTP status 400)

  The request is not supported for an organization that uses customer-managed encryption keys.

- `credential_auth_required` (HTTP status 400)

  The update omits the secret, but either lets the credential match a request that it did not match before or changes a setting in `auth`.

- `credential_host_not_allowed` (HTTP status 400)

  The request includes a host that no credential may reach.

- `credential_host_restricted` (HTTP status 400)

  The organization has a network rule that blocks requests to a host in the request or requires approval for them.

- `credential_limit_exceeded` (HTTP status 400)

  The Bundle already holds the maximum number of credentials. Only a create request returns this.

- `api_key_scope_missing` (HTTP status 403)

  The API key lacks the scope the request needs: `read:claude_tag` for a read, `write:claude_tag` for a change.

- `claude_tag_writes_not_enabled` (HTTP status 403)

  Changes through the Claude Tag API are not enabled for the organization.

- `compliance_configuration_restricted` (HTTP status 403)

  The organization's compliance configuration does not let Claude Tag store anything new.

- `organization_level_scoped_api_key_required` (HTTP status 403)

  The request was not authenticated with a scoped API key that is bound at the organization level.

- `remote_sessions_not_enabled` (HTTP status 403)

  Remote sessions are not enabled for the organization.

- `credential_already_exists` (HTTP status 409)

  Another credential of the Bundle has the same `allowed_hosts` and `path_prefixes`.

- `credential_host_in_use` (HTTP status 409)

  `allowed_hosts` covers a host that a read-only credential of the Bundle also covers.
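
A client can branch on `error.details.error_code` rather than on the HTTP status alone. In this minimal sketch, the helper names and the suggested next steps are assumptions drawn from the descriptions above, and the `sed` extraction assumes that the key and its value sit on one line and appear once in the body.

```bash
# Hypothetical helper: read a response body on stdin and print its error_code, if any.
# Assumption: "error_code" and its value are on one line and occur once.
error_code() {
  sed -n 's/.*"error_code"[[:space:]]*:[[:space:]]*"\([^"]*\)".*/\1/p'
}

# Hypothetical helper: suggest a next step for the error code $1 (illustrative wording).
next_step() {
  case $1 in
    bundle_attachment_not_supported|bundle_on_call)
      echo 'change the Bundle in claude.ai' ;;
    credential_host_not_allowed|credential_host_restricted|credential_host_in_use)
      echo 'review allowed_hosts' ;;
    credential_already_exists)
      echo 'check the existing credential with these hosts and paths' ;;
    api_key_scope_missing|organization_level_scoped_api_key_required)
      echo 'use an organization-level key with write:claude_tag' ;;
    '')
      echo 'no error code: treat as a general HTTP error' ;;
    *)
      echo "unhandled error code: $1" ;;
  esac
}

# Only the error.details.error_code path is shown; a real body may hold more fields.
body='{"error": {"details": {"error_code": "credential_host_in_use"}}}'
next_step "$(printf '%s\n' "$body" | error_code)" # prints "review allowed_hosts"
```

Branching on the code matters most for 409, where the two codes call for different fixes.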

## Example

```bash
curl "https://api.anthropic.com/v1/organizations/claude_tag/bundles/$BUNDLE_ID/credentials" \
    -H 'Content-Type: application/json' \
    -H 'anthropic-version: 2026-10-21' \
    -H 'anthropic-beta: experimental-claude-tag-2026-10-21' \
    -H "Authorization: Bearer $ANTHROPIC_API_KEY" \
    -d '{
          "allowed_hosts": [
            "api.example.com"
          ],
          "auth": {
            "headers": [
              {
                "name": "Authorization",
                "value": "Bearer YOUR_TOKEN"
              }
            ],
            "type": "bearer"
          },
          "display_name": "Internal billing API",
          "path_prefixes": [
            "/api/v1/"
          ]
        }'
```

### Response (200)

```json
{
  "id": "apc_01SvpyRQK3nN6eH9uhRA7n1q",
  "allowed_hosts": [
    "api.example.com"
  ],
  "auth": {
    "headers": [
      {
        "name": "Authorization"
      }
    ],
    "type": "bearer"
  },
  "bundle_id": "capp_011CZkZjLP1cWxj5EtMmdgbq",
  "created_at": "2026-12-09T18:00:00Z",
  "display_name": "Internal billing API",
  "last_used_at": null,
  "path_prefixes": [
    "/api/v1/"
  ],
  "read_only": false,
  "type": "bundle_credential",
  "updated_at": "2026-12-09T18:00:00Z"
}
```
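
The same endpoint also accepts HTTP Basic authentication. In this sketch, the function name, the wildcard host, the display name, and the username and password are placeholders, and `BUNDLE_ID` and `ANTHROPIC_API_KEY` are assumed to be set.

```bash
# Hypothetical wrapper: create a basic-auth credential for the hosts under example.com.
# path_prefixes is left out, on the assumption that this behaves like null and allows every path.
create_basic_credential() {
  curl "https://api.anthropic.com/v1/organizations/claude_tag/bundles/$BUNDLE_ID/credentials" \
      -H 'Content-Type: application/json' \
      -H 'anthropic-version: 2026-10-21' \
      -H 'anthropic-beta: experimental-claude-tag-2026-10-21' \
      -H "Authorization: Bearer $ANTHROPIC_API_KEY" \
      -d '{
            "allowed_hosts": [
              "*.example.com"
            ],
            "auth": {
              "password": "YOUR_PASSWORD",
              "type": "basic",
              "username": "YOUR_USERNAME"
            },
            "display_name": "Example basic-auth service"
          }'
}
```

Because neither the username nor the password is returned, the response's `auth` object should contain only `"type": "basic"`.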