---
title: Create Bundle Domain
url: https://platform.claude.com/docs/en/api/beta/organization/claude_tag/bundles/domains/create
---

# Create Bundle Domain

**POST** `/v1/organizations/claude_tag/bundles/{bundle_id}/domains`

Create a rule that allows or blocks requests in the sessions that can use a Bundle. In an Anthropic-hosted environment, the rule does not apply to Claude's fetch tool, or to API requests and Git operations on GitHub. A Bundle attached closer to the channel can override a block.

By default, allowing a named host covers only `GET`, `HEAD`, and `OPTIONS`, and it stops other methods to that host that only the environment allowed.

You can send the request again after a timeout or a 5xx response. The retry returns 409 if the Bundle Domain was already stored.
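
The retry behavior can be sketched as a small shell function that treats 409 as "already stored". The helper name `create_bundle_domain`, the three attempts, the 30-second timeout, and the backoff are assumptions for illustration, not API requirements.

```bash
# Hypothetical helper: create a Bundle Domain, retrying after a timeout or a 5xx.
# Usage: create_bundle_domain BUNDLE_ID JSON_BODY
create_bundle_domain() {
  for attempt in 1 2 3; do  # assumed attempt count
    # -w prints the HTTP status; any curl failure (such as a timeout) becomes 000.
    status=$(curl -s -o /dev/null -w '%{http_code}' --max-time 30 \
      "https://api.anthropic.com/v1/organizations/claude_tag/bundles/$1/domains" \
      -H 'Content-Type: application/json' \
      -H 'anthropic-version: 2026-10-21' \
      -H 'anthropic-beta: experimental-claude-tag-2026-10-21' \
      -H "Authorization: Bearer $ANTHROPIC_API_KEY" \
      -d "$2") || status=000

    case $status in
      200) echo created; return 0 ;;
      409) echo exists; return 0 ;;         # a rule with this match and action is stored
      000|5??) sleep "$((attempt * 2))" ;;  # assumed linear backoff before the next attempt
      *) echo "failed with HTTP $status" >&2; return 1 ;;
    esac
  done
  echo 'gave up after 3 attempts' >&2
  return 1
}
```

The sketch does not retry 400 or 403 responses, on the assumption that sending the same request again would fail the same way.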

## Path parameters

- `bundle_id: string`

  The Bundle's identifier, starting with `capp_`.

## Headers

- `"anthropic-version": optional string`

  The version of the Claude API you want to use.

  Read more in [versioning and version history](https://platform.claude.com/docs/en/api/versioning?sdk=http).

- `"anthropic-beta": optional array of AnthropicBeta`

  This endpoint is in beta: requests must send `experimental-claude-tag-2026-10-21` in this header.

  - `string`

  - `"computer-use-2024-10-22"`

  - `"computer-use-2025-01-24"`

  - `"output-128k-2025-02-19"`

  - `"mcp-client-2025-04-04"`

  - `"mcp-client-2025-11-20"`

  - `"dev-full-thinking-2025-05-14"`

  - `"interleaved-thinking-2025-05-14"`

  - `"code-execution-2025-05-22"`

  - `"context-1m-2025-08-07"`

  - `"context-management-2025-06-27"`

  - `"model-context-window-exceeded-2025-08-26"`

  - `"fast-mode-2026-02-01"`

  - `"output-300k-2026-03-24"`

  - `"user-profiles-2026-03-24"`

  - `"user-profiles-2026-08-18"`

  - `"user-profiles-2026-09-04"`

  - `"advisor-tool-2026-03-01"`

  - `"managed-agents-2026-04-01"`

  - `"dreaming-2026-04-21"`

  - `"thinking-token-count-2026-05-13"`

  - `"server-side-fallback-2026-06-01"`

  - `"server-side-fallback-2026-07-01"`

  - `"fallback-credit-2026-06-01"`

  - `"fallback-credit-2026-07-01"`

  - `"agent-memory-2026-07-22"`

  - `"mid-conversation-tool-changes-2026-07-01"`

  - `"compact-2026-01-12"`

  - `"computer-use-2025-11-24"`

  - `"mcp-tunnels-2026-06-22"`

  - `"structured-outputs-2025-11-13"`

  - `"task-budgets-2026-03-13"`

  - `"thinking-display-updates-2026-08-18"`

  - `"mid-conversation-output-config-2026-07-01"`

  - `"thinking-binding-controls-2026-08-01"`

  - `"mid-conversation-system-clear-at-2026-08-21"`

  - `"compact-2026-09-04"`

  - `"inline-tools-2026-09-15"`

  - `"mcp-client-2026-09-15"`

  - `"ce-plugins-2026-09-01"`

  - `"spend-limit-reads-2026-09-26"`

  - `"telemetry-destinations-2026-08-11"`

  - `"webhooks-2026-10-07"`

  - `"admin-user-sign-out-2026-10-08"`

  - `"message-threads-2026-08-12"`

  - `"analytics-usage-cost-2026-08-24"`

  - `"experimental-claude-tag-2026-10-21"`

  - `"admin-ip-allowlist-2026-10-22"`

  - `"ce-claude-code-managed-settings-2026-10-06"`

  - `"ce-connectors-2026-09-16"`

  - `"ce-project-tags-2026-10-09"`

  - `"efs-2026-10-01"`

  - `"google-managed-data-controls-2026-09-01"`

  - `"mcp-client-2026-11-21"`

  - `"platform-efs-attestation-2026-11-05"`

  - `"resumption-2026-10-08"`

  - `"thinking-display-titles-2026-12-01"`

  - `"user-profiles-billing-2026-10-01"`
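
Because `anthropic-beta` takes an array, a request may need to send more than one value. This minimal sketch always includes the required value and assumes that multiple values are joined with commas in a single header. The helper name `beta_header` is hypothetical.

```bash
# Hypothetical helper: print an anthropic-beta header for this endpoint.
# The required beta comes first; any arguments are appended to it.
beta_header() {
  value='experimental-claude-tag-2026-10-21'
  for extra in "$@"; do
    value="$value,$extra"  # assumption: values are comma-separated
  done
  printf 'anthropic-beta: %s\n' "$value"
}

beta_header
# anthropic-beta: experimental-claude-tag-2026-10-21
beta_header webhooks-2026-10-07
# anthropic-beta: experimental-claude-tag-2026-10-21,webhooks-2026-10-07
```

Pass the result to curl with `-H "$(beta_header)"`.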

## Body parameters

- `action: BetaClaudeTagBundleDomainAction`

  What happens to the requests that `match` covers.

  - `BetaClaudeTagBundleDomainAllow object`

    Let the requests through.

    - `type: "allow"`

  - `BetaClaudeTagBundleDomainBlock object`

    Refuse the requests.

    - `type: "block"`

- `match: BetaClaudeTagBundleDomainMatchParam`

  The requests to cover.

  - `hosts: array of string`

    The hosts. An entry is a hostname, or `*.` followed by a domain. `*.example.com` does not cover `example.com` itself. To allow every host, send `["*"]`. You cannot use `*` in a block or with other hosts.

  - `methods: optional array of BetaClaudeTagBundleDomainMethod or null`

    The HTTP methods. Null covers every method, including `POST` and `DELETE`. When omitted, defaults to `GET`, `HEAD`, and `OPTIONS` for an allow and to every method for a block.

    - `"GET"`

    - `"HEAD"`

    - `"POST"`

    - `"PUT"`

    - `"PATCH"`

    - `"DELETE"`

    - `"OPTIONS"`

  - `path_patterns: optional array of string or null`

    RE2 regular expressions for the paths. A pattern can match anywhere in the path, so start it with `^` to match only from the beginning. Null, the default, covers every path.

  - `ports: optional array of number or null`

    The port numbers. Defaults to `[443]` for an allow and to null for a block. Null covers every port and is not valid for an allow.
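
To see which requests a `hosts` entry or a `path_patterns` entry would cover, you can approximate the rules locally. This is a sketch, not the service's matcher: the helper names are hypothetical, and it swaps in POSIX extended regular expressions (`grep -E`) for RE2, which agree on simple patterns such as these but not on all syntax.

```bash
# Hypothetical helper: succeed when the hosts entry $1 covers the hostname $2.
host_matches() {
  case $1 in
    '*') return 0 ;;   # covers every host
    '*.'*)
      suffix=${1#?}    # drop the leading *, leaving ".example.com"
      case $2 in
        ?*"$suffix") return 0 ;;  # a host under that domain, not the domain itself
        *) return 1 ;;
      esac
      ;;
    *) [ "$1" = "$2" ] ;;  # a plain hostname must match exactly
  esac
}

# Hypothetical helper: succeed when the pattern $1 matches anywhere in the path $2.
# Uses grep -E as a stand-in for RE2.
path_matches() {
  printf '%s\n' "$2" | grep -Eq -- "$1"
}

host_matches '*.example.com' api.example.com && echo covered     # covered
host_matches '*.example.com' example.com || echo 'not covered'   # not covered
path_matches '/docs' /internal/docs && echo covered              # covered
path_matches '^/docs(/|$)' /internal/docs || echo 'not covered'  # not covered
```

To cover a domain and its subdomains, list both `example.com` and `*.example.com`.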

## Returns

- `BetaClaudeTagBundleDomain object`

  A network rule of a Bundle. It allows or blocks requests in the sessions that can use the Bundle.

  - `type: "bundle_domain"`

  - `id: string`

    The Bundle Domain's identifier. Starts with `apr_`.

  - `action: BetaClaudeTagBundleDomainAction`

    What happens to the requests that `match` covers.

    - `BetaClaudeTagBundleDomainAllow object`

      Let the requests through.

      - `type: "allow"`

    - `BetaClaudeTagBundleDomainBlock object`

      Refuse the requests.

      - `type: "block"`

  - `bundle_id: string`

    The Bundle's identifier. Starts with `capp_`.

  - `created_at: string`

    Time the Bundle Domain was created.

    format: date-time

  - `match: BetaClaudeTagBundleDomainMatch`

    The requests the Bundle Domain covers.

    - `condition: string or null`

      A CEL expression that the requests must also satisfy. Null when there is none. This API cannot set it.

    - `hosts: array of string`

      The hosts. An entry is a hostname, or `*.` followed by a domain, which covers the hosts under that domain and not the domain itself. `["*"]` covers every host. Never empty.

    - `methods: array of BetaClaudeTagBundleDomainMethod or null`

      The HTTP methods. Null for every method.

      - `"GET"`

      - `"HEAD"`

      - `"POST"`

      - `"PUT"`

      - `"PATCH"`

      - `"DELETE"`

      - `"OPTIONS"`

    - `path_patterns: array of string or null`

      RE2 regular expressions for the paths. Null for every path.

    - `ports: array of number or null`

      The ports. Null for every port.

  - `read_only: boolean`

    True when this API cannot update or delete the Bundle Domain.

  - `updated_at: string`

    Time of the last change to the Bundle Domain.

    format: date-time
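
A null `methods`, `path_patterns`, or `ports` means the rule covers every value, so code that reads the response should not treat null as an empty list. One way to handle this, assuming `jq` is installed, is sketched here. The helper name `summarize_bundle_domain` and the output format are hypothetical.

```bash
# Hypothetical helper: read a Bundle Domain on stdin and print a one-line summary.
# Assumes jq is installed.
summarize_bundle_domain() {
  jq -r '
    # Print "any" for null; otherwise join the entries with commas.
    def show: if . == null then "any" else map(tostring) | join(",") end;
    "\(.id) \(.action.type)"
    + " hosts=\(.match.hosts | show)"
    + " methods=\(.match.methods | show)"
    + " paths=\(.match.path_patterns | show)"
    + " ports=\(.match.ports | show)"
    + " read_only=\(.read_only)"'
}
```

Pipe the response body into the function, for example `summarize_bundle_domain < response.json`, where `response.json` is a hypothetical file that holds the response.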

## Errors

This endpoint can also return the general [HTTP errors](https://platform.claude.com/docs/en/api/errors?sdk=http).

Each code below is the value of `error.details.error_code` in the response body.

- `bundle_attachment_not_supported` (HTTP status 400)

  The Bundle has an attachment this API does not support editing, so the Bundle can be changed only in claude.ai.

- `bundle_on_call` (HTTP status 400)

  The Bundle is managed in claude.ai and cannot be changed through the API.

- `cmek_not_ruled_out` (HTTP status 400)

  The request is not supported for an organization that may use customer-managed encryption keys.

- `cmek_operation_unsupported` (HTTP status 400)

  The request is not supported for an organization that uses customer-managed encryption keys.

- `credential_host_restricted` (HTTP status 400)

  The organization has a network rule that blocks, or requires approval for, requests to one of the hosts you sent.

- `domain_limit_exceeded` (HTTP status 400)

  The Bundle already holds the maximum number of Bundle Domains. Only a create request returns this code.

- `api_key_scope_missing` (HTTP status 403)

  The API key lacks the scope the request needs: `read:claude_tag` for a read, `write:claude_tag` for a change.

- `claude_tag_writes_not_enabled` (HTTP status 403)

  Changes through the Claude Tag API are not enabled for the organization.

- `compliance_configuration_restricted` (HTTP status 403)

  The organization's compliance configuration does not let Claude Tag store anything new.

- `organization_level_scoped_api_key_required` (HTTP status 403)

  The credential is not a scoped API key that is bound at the organization level.

- `remote_sessions_not_enabled` (HTTP status 403)

  Remote sessions are not enabled for the organization.

- `domain_already_exists` (HTTP status 409)

  Another Bundle Domain of the Bundle has the same `match` and `action`.
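
Several codes share an HTTP status, so a client can branch on `error.details.error_code` instead. The sketch groups the codes by a likely next step. The helper name `next_step`, the grouping, and the messages are assumptions for illustration.

```bash
# Hypothetical helper: map an error_code to a suggested next step.
# The grouping and the wording are assumptions, not API output.
next_step() {
  case $1 in
    domain_already_exists)
      echo 'nothing to do: the rule is already stored' ;;
    bundle_attachment_not_supported|bundle_on_call)
      echo 'change the Bundle in claude.ai' ;;
    api_key_scope_missing|organization_level_scoped_api_key_required)
      echo 'use an organization-level scoped key with write:claude_tag' ;;
    credential_host_restricted)
      echo 'review the hosts against the organization network rules' ;;
    domain_limit_exceeded)
      echo 'remove or merge existing Bundle Domains' ;;
    cmek_not_ruled_out|cmek_operation_unsupported)
      echo 'not supported with customer-managed encryption keys' ;;
    claude_tag_writes_not_enabled|remote_sessions_not_enabled|compliance_configuration_restricted)
      echo 'check the organization settings' ;;
    *)
      echo 'see the general HTTP errors' ;;
  esac
}

next_step bundle_on_call  # change the Bundle in claude.ai
```

If `jq` is installed, `jq -r '.error.details.error_code // empty'` reads the code from a response body.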

## Example

```bash
curl "https://api.anthropic.com/v1/organizations/claude_tag/bundles/$BUNDLE_ID/domains" \
    -H 'Content-Type: application/json' \
    -H 'anthropic-version: 2026-10-21' \
    -H 'anthropic-beta: experimental-claude-tag-2026-10-21' \
    -H "Authorization: Bearer $ANTHROPIC_API_KEY" \
    -d '{
          "action": {
            "type": "allow"
          },
          "match": {
            "hosts": [
              "example.com"
            ],
            "path_patterns": [
              "^/docs(/|$)"
            ]
          }
        }'
```

### Response (200)

```json
{
  "id": "apr_01SvpyRQK3nN6eH9uhRA7n1q",
  "action": {
    "type": "allow"
  },
  "bundle_id": "capp_011CZkZjLP1cWxj5EtMmdgbq",
  "created_at": "2026-12-01T17:00:00Z",
  "match": {
    "condition": null,
    "hosts": [
      "example.com"
    ],
    "methods": [
      "GET",
      "HEAD",
      "OPTIONS"
    ],
    "path_patterns": [
      "^/docs(/|$)"
    ],
    "ports": [
      443
    ]
  },
  "read_only": false,
  "type": "bundle_domain",
  "updated_at": "2026-12-01T17:00:00Z"
}
```
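
Two other common rules are a block and an allow that overrides the defaults. This sketch builds a request body for each. The hosts, path, ports, variable names, and the `post_rule` helper are hypothetical values chosen for illustration.

```bash
# Block a domain and its subdomains. With methods and ports omitted,
# a block covers every method and every port. The hosts are hypothetical.
block_body='{
  "action": {"type": "block"},
  "match": {"hosts": ["example.net", "*.example.net"]}
}'

# Allow GET and POST under /v1/ on two ports, replacing the allow defaults.
# The host, path, and ports are hypothetical.
allow_post_body='{
  "action": {"type": "allow"},
  "match": {
    "hosts": ["api.example.com"],
    "methods": ["GET", "POST"],
    "path_patterns": ["^/v1/"],
    "ports": [443, 8443]
  }
}'

# Hypothetical helper: send the JSON body in $1 to the create endpoint.
post_rule() {
  curl "https://api.anthropic.com/v1/organizations/claude_tag/bundles/$BUNDLE_ID/domains" \
    -H 'Content-Type: application/json' \
    -H 'anthropic-version: 2026-10-21' \
    -H 'anthropic-beta: experimental-claude-tag-2026-10-21' \
    -H "Authorization: Bearer $ANTHROPIC_API_KEY" \
    -d "$1"
}
```

With `BUNDLE_ID` and `ANTHROPIC_API_KEY` set, run `post_rule "$block_body"` or `post_rule "$allow_post_body"`.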