---
title: Create Deployment
url: https://platform.claude.com/docs/en/api/beta/deployments/create
---

# Create Deployment

**POST** `/v1/deployments`

Creates a deployment, which binds an agent to an environment, credentials, initial events, and an optional schedule.

## Headers

- `"anthropic-version": optional string`

  The version of the Claude API you want to use.

  For details and the version history, see the [versioning documentation](https://platform.claude.com/docs/en/api/versioning?sdk=http).

- `"anthropic-beta": optional array of AnthropicBeta`

  This endpoint is in beta: although the header is typed as optional, requests must send `managed-agents-2026-04-01` in it.

  - `string`

  - `"computer-use-2024-10-22"`

  - `"computer-use-2025-01-24"`

  - `"output-128k-2025-02-19"`

  - `"mcp-client-2025-04-04"`

  - `"mcp-client-2025-11-20"`

  - `"dev-full-thinking-2025-05-14"`

  - `"interleaved-thinking-2025-05-14"`

  - `"code-execution-2025-05-22"`

  - `"context-1m-2025-08-07"`

  - `"context-management-2025-06-27"`

  - `"model-context-window-exceeded-2025-08-26"`

  - `"fast-mode-2026-02-01"`

  - `"output-300k-2026-03-24"`

  - `"user-profiles-2026-03-24"`

  - `"user-profiles-2026-08-18"`

  - `"user-profiles-2026-09-04"`

  - `"advisor-tool-2026-03-01"`

  - `"managed-agents-2026-04-01"`

  - `"dreaming-2026-04-21"`

  - `"thinking-token-count-2026-05-13"`

  - `"server-side-fallback-2026-06-01"`

  - `"server-side-fallback-2026-07-01"`

  - `"fallback-credit-2026-06-01"`

  - `"fallback-credit-2026-07-01"`

  - `"agent-memory-2026-07-22"`

  - `"mid-conversation-tool-changes-2026-07-01"`

  - `"compact-2026-01-12"`

  - `"computer-use-2025-11-24"`

  - `"mcp-tunnels-2026-06-22"`

  - `"structured-outputs-2025-11-13"`

  - `"task-budgets-2026-03-13"`

  - `"thinking-display-updates-2026-08-18"`

  - `"mid-conversation-output-config-2026-07-01"`

  - `"thinking-binding-controls-2026-08-01"`

  - `"mid-conversation-system-clear-at-2026-08-21"`

  - `"compact-2026-09-04"`

  - `"inline-tools-2026-09-15"`

  - `"mcp-client-2026-09-15"`

  - `"ce-plugins-2026-09-01"`

  - `"spend-limit-reads-2026-09-26"`

  - `"telemetry-destinations-2026-08-11"`

  - `"webhooks-2026-10-07"`

  - `"admin-user-sign-out-2026-10-08"`

  - `"message-threads-2026-08-12"`

  - `"analytics-usage-cost-2026-08-24"`

  - `"experimental-claude-tag-2026-10-21"`

  - `"admin-ip-allowlist-2026-10-22"`

  - `"ce-claude-code-managed-settings-2026-10-06"`

  - `"ce-connectors-2026-09-16"`

  - `"ce-project-tags-2026-10-09"`

  - `"efs-2026-10-01"`

  - `"google-managed-data-controls-2026-09-01"`

  - `"mcp-client-2026-11-21"`

  - `"platform-efs-attestation-2026-11-05"`

  - `"resumption-2026-10-08"`

  - `"thinking-display-titles-2026-12-01"`

  - `"user-profiles-billing-2026-10-01"`

- `"anthropic-workspace-id": optional string`

  Optional header to select the Workspace for this request. The value is a Workspace ID (for example, `wrkspc_011CZkZaBF1tNoB5wlCeusgy`).

  Only needed for credentials that can act on more than one Workspace. A credential that belongs to a specific Workspace may omit it; if sent, it must match that Workspace.
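
The header rules above can be sketched as a small helper that always sends the beta value and adds the Workspace header only when an ID is given. The function name `deployment_headers` is hypothetical, the version value is taken from the examples on this page, and authentication is left out because it differs by platform.

```bash
# Hypothetical helper: prints one request header per line.
# $1 (optional): Workspace ID, for credentials that span several Workspaces.
deployment_headers() {
  printf '%s\n' \
    'Content-Type: application/json' \
    'anthropic-version: 2026-10-21' \
    'anthropic-beta: managed-agents-2026-04-01'

  # Skip the Workspace header when no ID is passed.
  if [ -n "${1:-}" ]; then
    printf 'anthropic-workspace-id: %s\n' "$1"
  fi
}

deployment_headers wrkspc_011CZkZaBF1tNoB5wlCeusgy
```

If the output is redirected to a file, curl 7.55.0 or later can read it with `-H @headers.txt` (the file name is arbitrary).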

## Body parameters

- `agent: string or BetaManagedAgentsAgentParams`

  Agent to deploy. Accepts the `agent` ID string, which pins the latest version, or an `agent` object with both id and version specified. The agent must exist and not be archived.

  - `string`

  - `BetaManagedAgentsAgentParams object`

    Specification for an agent. Provide a specific `version`, or use the short form `agent="agent_id"` for the most recent version.

    - `type: "agent"`

    - `id: string`

      The `agent` ID.

      minLength: 1, maxLength: 128

    - `version: optional number`

      The specific `agent` version to use. Omit to use the latest version. Must be at least 1 if specified.

      format: int32

- `environment_id: string`

  ID of the `environment` defining the container configuration for sessions created from this deployment.

  minLength: 1, maxLength: 128

- `initial_events: array of BetaManagedAgentsDeploymentInitialEventParams`

  Events to send to each session immediately after creation. Minimum 1, maximum 50.

  - `BetaManagedAgentsUserMessageEventParams object`

    Parameters for sending a user message to the session.

    - `type: "user.message"`

    - `content: array of BetaManagedAgentsTextBlock or BetaManagedAgentsImageBlock or BetaManagedAgentsDocumentBlock or BetaManagedAgentsRedactedBlock`

      Array of content blocks for the user message.

      - `BetaManagedAgentsTextBlock object`

        Regular text content.

        - `type: "text"`

        - `text: string`

          The text content.

          minLength: 1

      - `BetaManagedAgentsImageBlock object`

        Image content, specified directly as base64 data or referenced by URL or file ID.

        - `type: "image"`

        - `source: BetaManagedAgentsBase64ImageSource or BetaManagedAgentsURLImageSource or BetaManagedAgentsFileImageSource`

          The source of the image data.

          - `BetaManagedAgentsBase64ImageSource object`

            Base64-encoded image data.

            - `type: "base64"`

            - `data: string`

              Base64-encoded image data.

              minLength: 1

            - `media_type: string`

              MIME type of the image (e.g., "image/png", "image/jpeg", "image/gif", "image/webp").

              minLength: 1

          - `BetaManagedAgentsURLImageSource object`

            Image referenced by URL.

            - `type: "url"`

            - `url: string`

              URL of the image to fetch.

              minLength: 1

          - `BetaManagedAgentsFileImageSource object`

            Image referenced by file ID.

            - `type: "file"`

            - `file_id: string`

              ID of a previously uploaded file.

              minLength: 1

      - `BetaManagedAgentsDocumentBlock object`

        Document content, specified directly as base64 data or plain text, or referenced by URL or file ID.

        - `type: "document"`

        - `source: BetaManagedAgentsBase64DocumentSource or BetaManagedAgentsPlainTextDocumentSource or BetaManagedAgentsURLDocumentSource or BetaManagedAgentsFileDocumentSource`

          The source of the document data.

          - `BetaManagedAgentsBase64DocumentSource object`

            Base64-encoded document data.

            - `type: "base64"`

            - `data: string`

              Base64-encoded document data.

              minLength: 1

            - `media_type: string`

              MIME type of the document (e.g., "application/pdf").

              minLength: 1

          - `BetaManagedAgentsPlainTextDocumentSource object`

            Plain text document content.

            - `type: "text"`

            - `data: string`

              The plain text content.

              minLength: 1

            - `media_type: "text/plain"`

              MIME type of the text content. Must be "text/plain".

          - `BetaManagedAgentsURLDocumentSource object`

            Document referenced by URL.

            - `type: "url"`

            - `url: string`

              URL of the document to fetch.

              minLength: 1

          - `BetaManagedAgentsFileDocumentSource object`

            Document referenced by file ID.

            - `type: "file"`

            - `file_id: string`

              ID of a previously uploaded file.

              minLength: 1

        - `context: optional string or null`

          Additional context about the document for the model.

        - `title: optional string or null`

          The title of the document.

      - `BetaManagedAgentsRedactedBlock object`

        Placeholder for content withheld by Anthropic model policy.

        - `type: "redacted"`

  - `BetaManagedAgentsUserDefineOutcomeEventParams object`

    Parameters for defining an outcome the agent should work toward. The agent begins work on receipt.

    - `type: "user.define_outcome"`

    - `description: string`

      What the agent should produce. This is the task specification.

    - `rubric: BetaManagedAgentsFileRubricParams or BetaManagedAgentsTextRubricParams`

      How to grade the outcome. Text or file reference.

      - `BetaManagedAgentsFileRubricParams object`

        Rubric referenced by a file uploaded via the Files API.

        - `type: "file"`

        - `file_id: string`

          ID of the rubric file.

      - `BetaManagedAgentsTextRubricParams object`

        Rubric content provided inline as text.

        - `type: "text"`

        - `content: string`

          Rubric content as plain text or Markdown; the grader treats it as freeform text. Maximum 262144 characters.

          maxLength: 262144

    - `max_iterations: optional number or null`

      Maximum number of evaluate-and-revise cycles before giving up. Default 3, maximum 20.

      format: int32

  - `BetaManagedAgentsSystemMessageEventParams object`

    Privileged context for the accompanying turn and all subsequent turns, appended to the session's system context as a `role: "system"` turn rather than replacing the top-level system prompt. At most one per request: it must be the final event and immediately follow the `user.message`, `user.tool_result`, or `user.custom_tool_result` it accompanies. Only supported on models that accept mid-conversation system messages.

    - `type: "system.message"`

    - `content: array of BetaManagedAgentsSystemContentBlock`

      System content blocks to append. Text-only.

      - `type: "text"`

      - `text: string`

        The text content.

        minLength: 1

- `name: string`

  Human-readable name for the deployment.

  minLength: 1, maxLength: 256

- `async_tools: optional BetaManagedAgentsSessionAsyncToolsParams`

  Whether the agent can keep working and respond to messages while its tool calls run. Applies to each session created from this deployment. With `enabled`, the request fails with a 400 response if any model the agent can use does not support async tools. Defaults to `{"type": "disabled"}`.

  - `BetaManagedAgentsSessionAsyncToolsEnabledParams object`

    The agent can keep working while its tool calls run.

    - `type: "enabled"`

  - `BetaManagedAgentsSessionAsyncToolsDisabledParams object`

    The agent waits for the results of its tool calls before resuming work.

    - `type: "disabled"`

- `budget: optional BetaManagedAgentsBudgetLimit or null`

  Enforced spend ceiling, copied onto each session created from this deployment at session-creation time. Omit to leave sessions uncapped. The deployed agent's model must have a public list price, or the request is rejected. A multiagent roster is re-validated in full each time the deployment fires and copies the cap, and that check fails closed in the same way.

  - `type: "limit"`

  - `max_list_cost: BetaMonetaryAmount`

    Maximum list cost the session may accrue. List price is used regardless of any negotiated discount, so the cap triggers when or before the actual charge reaches this amount.

    - `amount: string`

      Amount in minor units of the currency, as an integer decimal string with no leading zeros: "2500" is $25.00 and "50" is fifty cents. It is a string rather than a number so that no floating-point rounding is ever applied.

      maxLength: 19, pattern: ^(0|[1-9]\d*)$

    - `currency: BetaCurrency`

      Uppercase ISO-4217 currency code. `USD` is the only currency currently supported; the accepted set is closed and grows only when a new currency is priced.

- `description: optional string or null`

  Description of what the deployment does.

  maxLength: 2048

- `metadata: optional map[string]`

  Arbitrary key-value metadata. Maximum 16 pairs, with keys up to 64 characters and values up to 512 characters.

- `resources: optional array of BetaManagedAgentsGitHubRepositoryResourceParams or BetaManagedAgentsFileResourceParams or BetaManagedAgentsMemoryStoreResourceParam`

  Resources (e.g., repositories, files) to mount into each session's container. Maximum 500.

  - `BetaManagedAgentsGitHubRepositoryResourceParams object`

    Mount a GitHub repository into the session's container.

    - `type: "github_repository"`

    - `url: string`

      GitHub URL of the repository.

      minLength: 1, maxLength: 2048

    - `authorization_token: optional string`

      GitHub authorization token used to clone the repository. Required for private repositories; optional for public ones.

      minLength: 1, maxLength: 4096

    - `checkout: optional BetaManagedAgentsBranchCheckout or BetaManagedAgentsCommitCheckout or null`

      Branch or commit to check out. Defaults to the repository's default branch.

      - `BetaManagedAgentsBranchCheckout object`

        - `type: "branch"`

        - `name: string`

          Branch name to check out.

          minLength: 1, maxLength: 255

      - `BetaManagedAgentsCommitCheckout object`

        - `type: "commit"`

        - `sha: string`

          Full commit SHA to check out.

          minLength: 7, maxLength: 64, pattern: ^[0-9a-fA-F]+$

    - `mount_path: optional string or null`

      Mount path in the container. Defaults to `/workspace/<repo-name>`.

      minLength: 1, maxLength: 4096

  - `BetaManagedAgentsFileResourceParams object`

    Mount a file uploaded via the Files API into the session.

    - `type: "file"`

    - `file_id: string`

      ID of a previously uploaded file.

      minLength: 1, maxLength: 128

    - `mount_path: optional string or null`

      Mount path in the container. Defaults to `/mnt/session/uploads/<file_id>`.

      minLength: 1, maxLength: 4096

  - `BetaManagedAgentsMemoryStoreResourceParam object`

    Parameters for attaching a memory store to an agent session.

    - `type: "memory_store"`

    - `memory_store_id: string`

      The memory store ID (`memstore_...`). Must belong to the caller's organization and workspace.

      pattern: ^memstore_[a-zA-Z0-9_]+$

    - `access: optional "read_write" or "read_only" or null`

      Access mode for the mounted store. Defaults to `read_write`. `read_only` mounts the store as a read-only filesystem.

      - `"read_write"`

      - `"read_only"`

    - `instructions: optional string or null`

      Per-attachment guidance for the agent on how to use this store. Rendered into the memory section of the system prompt. Max 4096 chars.

      maxLength: 4096

- `schedule: optional BetaManagedAgentsScheduleParams or null`

  Optional recurring cron schedule. When present, the deployment fires automatically. Both `expression` and `timezone` are required when `schedule` is set.

  - `type: "cron"`

  - `expression: string`

    5-field POSIX cron expression: minute hour day-of-month month day-of-week (e.g., "0 9 * * 1-5" for weekdays at 9am). Day-of-week is 0-7, where 0 and 7 both mean Sunday. Extended cron syntax (seconds or year fields, and the special characters L, W, #, and ?) is not supported, nor are predefined shortcuts such as @daily.

    minLength: 1, maxLength: 256

  - `timezone: string`

    Required. IANA timezone identifier (e.g., "America/Los_Angeles", "UTC"). Validated against the IANA timezone database.

    minLength: 1

- `vault_ids: optional array of string`

  Vault IDs for stored credentials the agent can use during sessions created from this deployment. Maximum 50.
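
The `initial_events` count limit and the `system.message` placement rule can be checked before sending. This is a minimal sketch that works only on the ordered list of event `type` values; the function name `valid_event_order` is hypothetical, and the server may apply further validation.

```bash
# Hypothetical pre-check: arguments are event types, in request order.
valid_event_order() {
  # The request must carry between 1 and 50 events.
  if [ "$#" -lt 1 ] || [ "$#" -gt 50 ]; then
    return 1
  fi

  previous=
  position=0
  for event in "$@"; do
    position=$((position + 1))
    if [ "$event" = system.message ]; then
      # It must be last, which also rules out a second system.message.
      [ "$position" -eq "$#" ] || return 1
      # It must directly follow the turn it accompanies.
      case $previous in
        user.message|user.tool_result|user.custom_tool_result) ;;
        *) return 1 ;;
      esac
    fi
    previous=$event
  done
  return 0
}

valid_event_order user.message system.message && echo "order ok"
```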
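
Because `budget.max_list_cost.amount` is a string of minor units with no leading zeros, a dollar figure is best converted with string operations rather than floating-point arithmetic. A minimal sketch, assuming USD with two decimal places; the function name `to_minor_units` is hypothetical.

```bash
# Hypothetical helper: converts a dollar amount such as 25.00 to "2500".
to_minor_units() {
  # Accept digits with at most two decimal places.
  printf '%s\n' "$1" | grep -Eq '^[0-9]+(\.[0-9]{1,2})?$' || return 1

  case $1 in
    *.*) whole=${1%.*}; frac=${1#*.} ;;
    *)   whole=$1;      frac= ;;
  esac

  # Right-pad the fraction to exactly two digits (9 -> 90, empty -> 00).
  frac=$(printf '%s00\n' "$frac" | cut -c1-2)

  # Strip leading zeros; an all-zero value becomes a single 0.
  amount=$(printf '%s%s\n' "$whole" "$frac" | sed 's/^0*//')
  amount=${amount:-0}

  # Enforce the documented maxLength of 19.
  [ "${#amount}" -le 19 ] || return 1
  printf '%s\n' "$amount"
}

# Print a budget object capped at $25.00.
printf '{"type": "limit", "max_list_cost": {"amount": "%s", "currency": "USD"}}\n' \
  "$(to_minor_units 25.00)"
```

With this helper, `0.50` becomes `50` and `19.9` becomes `1990`, while an input with three decimal places is rejected instead of rounded.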
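
The three `resources` variants can be combined in one array. In this sketch, the function name `resources_json`, the repository URL, the file ID, the memory store ID, the mount path, and the instruction text are all hypothetical placeholders.

```bash
# Hypothetical helper: prints a resources array with one entry of each type.
# $1: GitHub token, assumed to need no JSON escaping.
# The URL, IDs, mount path, and instructions are placeholders.
resources_json() {
  cat <<JSON
[
  {
    "type": "github_repository",
    "url": "https://github.com/example-org/orders",
    "authorization_token": "$1",
    "checkout": {"type": "branch", "name": "main"}
  },
  {
    "type": "file",
    "file_id": "file_example",
    "mount_path": "/workspace/input.csv"
  },
  {
    "type": "memory_store",
    "memory_store_id": "memstore_example",
    "access": "read_only",
    "instructions": "Consult this store for report formatting conventions."
  }
]
JSON
}

resources_json placeholder-token
```

The repository entry omits `mount_path`, so by the documented default it would mount at `/workspace/orders`.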
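
A rough shape check can catch unsupported `schedule.expression` values early. This sketch splits fields on single spaces and checks only the length, the field count, and the unsupported characters and shortcuts. The function name `looks_like_cron` is hypothetical.

```bash
# Hypothetical pre-check: shape only, field ranges are not validated.
looks_like_cron() {
  # Enforce the documented maxLength of 256.
  [ "${#1}" -le 256 ] || return 1

  # Exactly five fields, none containing L, W, #, ?, or @.
  # This rejects seconds or year fields, L, W, #, ?, and @ shortcuts.
  printf '%s\n' "$1" | grep -Eq '^[^ LW#?@]+( [^ LW#?@]+){4}$'
}

looks_like_cron '0 9 * * 1-5' && echo "expression has a supported shape"
```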

## Returns

- `BetaManagedAgentsDeployment object`

  A deployment is a configured instance of an agent. It binds the agent to everything needed to run it autonomously: an environment, credentials, initial events, and an optional schedule.

  - `type: "deployment"`

  - `id: string`

    Unique identifier for this deployment.

  - `agent: BetaManagedAgentsAgentReference`

    Reference to the agent this deployment runs, resolved to a concrete version.

    - `type: "agent"`

    - `id: string`

    - `version: number`

      format: int32

  - `archived_at: string or null`

    Time the deployment was archived. Null if not archived.

    format: date-time

  - `async_tools: BetaManagedAgentsSessionAsyncTools`

    Whether the agent can keep working and respond to messages while its tool calls run. Applies to each session created from this deployment.

    - `BetaManagedAgentsSessionAsyncToolsEnabled object`

      The agent can keep working while its tool calls run.

      - `type: "enabled"`

    - `BetaManagedAgentsSessionAsyncToolsDisabled object`

      The agent waits for the results of its tool calls before resuming work.

      - `type: "disabled"`

  - `created_at: string`

    Time the deployment was created.

    format: date-time

  - `description: string or null`

    Description of what the deployment does.

  - `environment_id: string`

    ID of the `environment` where sessions run.

  - `initial_events: array of BetaManagedAgentsDeploymentInitialEvent`

    Events sent to each session immediately after creation.

    - `BetaManagedAgentsDeploymentUserMessageEvent object`

      A user message sent to the session.

      - `type: "user.message"`

      - `content: array of BetaManagedAgentsTextBlock or BetaManagedAgentsImageBlock or BetaManagedAgentsDocumentBlock or BetaManagedAgentsRedactedBlock`

        Array of content blocks for the user message.

        - `BetaManagedAgentsTextBlock object`

          Regular text content.

          - `type: "text"`

          - `text: string`

            The text content.

            minLength: 1

        - `BetaManagedAgentsImageBlock object`

          Image content, specified directly as base64 data or referenced by URL or file ID.

          - `type: "image"`

          - `source: BetaManagedAgentsBase64ImageSource or BetaManagedAgentsURLImageSource or BetaManagedAgentsFileImageSource`

            The source of the image data.

            - `BetaManagedAgentsBase64ImageSource object`

              Base64-encoded image data.

              - `type: "base64"`

              - `data: string`

                Base64-encoded image data.

                minLength: 1

              - `media_type: string`

                MIME type of the image (e.g., "image/png", "image/jpeg", "image/gif", "image/webp").

                minLength: 1

            - `BetaManagedAgentsURLImageSource object`

              Image referenced by URL.

              - `type: "url"`

              - `url: string`

                URL of the image to fetch.

                minLength: 1

            - `BetaManagedAgentsFileImageSource object`

              Image referenced by file ID.

              - `type: "file"`

              - `file_id: string`

                ID of a previously uploaded file.

                minLength: 1

        - `BetaManagedAgentsDocumentBlock object`

          Document content, specified directly as base64 data or plain text, or referenced by URL or file ID.

          - `type: "document"`

          - `source: BetaManagedAgentsBase64DocumentSource or BetaManagedAgentsPlainTextDocumentSource or BetaManagedAgentsURLDocumentSource or BetaManagedAgentsFileDocumentSource`

            The source of the document data.

            - `BetaManagedAgentsBase64DocumentSource object`

              Base64-encoded document data.

              - `type: "base64"`

              - `data: string`

                Base64-encoded document data.

                minLength: 1

              - `media_type: string`

                MIME type of the document (e.g., "application/pdf").

                minLength: 1

            - `BetaManagedAgentsPlainTextDocumentSource object`

              Plain text document content.

              - `type: "text"`

              - `data: string`

                The plain text content.

                minLength: 1

              - `media_type: "text/plain"`

                MIME type of the text content. Must be "text/plain".

            - `BetaManagedAgentsURLDocumentSource object`

              Document referenced by URL.

              - `type: "url"`

              - `url: string`

                URL of the document to fetch.

                minLength: 1

            - `BetaManagedAgentsFileDocumentSource object`

              Document referenced by file ID.

              - `type: "file"`

              - `file_id: string`

                ID of a previously uploaded file.

                minLength: 1

          - `context: optional string or null`

            Additional context about the document for the model.

          - `title: optional string or null`

            The title of the document.

        - `BetaManagedAgentsRedactedBlock object`

          Placeholder for content withheld by Anthropic model policy.

          - `type: "redacted"`

    - `BetaManagedAgentsDeploymentUserDefineOutcomeEvent object`

      An outcome the agent should work toward. The agent begins work on receipt.

      - `type: "user.define_outcome"`

      - `description: string`

        What the agent should produce. This is the task specification.

      - `rubric: BetaManagedAgentsFileRubric or BetaManagedAgentsTextRubric`

        How to grade the outcome. Text or file reference.

        - `BetaManagedAgentsFileRubric object`

          Rubric referenced by a file uploaded via the Files API.

          - `type: "file"`

          - `file_id: string`

            ID of the rubric file.

        - `BetaManagedAgentsTextRubric object`

          Rubric content provided inline as text.

          - `type: "text"`

          - `content: string`

            Rubric content as plain text or Markdown; the grader treats it as freeform text.

      - `max_iterations: optional number or null`

        Maximum number of evaluate-and-revise cycles before giving up. Default 3, maximum 20.

        format: int32

    - `BetaManagedAgentsDeploymentSystemMessageEvent object`

      Privileged context for the accompanying turn and all subsequent turns, appended to the session's system context as a `role: "system"` turn rather than replacing the top-level system prompt.

      - `type: "system.message"`

      - `content: array of BetaManagedAgentsSystemContentBlock`

        System content blocks to append. Text-only.

        - `type: "text"`

        - `text: string`

          The text content.

          minLength: 1

  - `metadata: map[string]`

    Arbitrary key-value metadata. Maximum 16 pairs.

  - `name: string`

    Human-readable name.

  - `paused_reason: BetaManagedAgentsDeploymentPausedReason or null`

    Why the deployment is `paused`. Non-null exactly when `status` is `paused`; null otherwise.

    - `BetaManagedAgentsManualDeploymentPausedReason object`

      The caller invoked the pause endpoint on the deployment.

      - `type: "manual"`

    - `BetaManagedAgentsErrorDeploymentPausedReason object`

      A scheduled run failed with an error that automatically pauses the deployment.

      - `type: "error"`

      - `error: BetaManagedAgentsDeploymentPausedReasonErrorObject`

        The failed run's error.

        - `BetaManagedAgentsEnvironmentArchivedDeploymentPausedReasonErrorObject object`

          The deployment's environment was archived.

          - `type: "environment_archived_error"`

        - `BetaManagedAgentsAgentArchivedDeploymentPausedReasonErrorObject object`

          The deployment's agent was archived.

          - `type: "agent_archived_error"`

        - `BetaManagedAgentsEnvironmentNotFoundDeploymentPausedReasonErrorObject object`

          The deployment's environment no longer exists.

          - `type: "environment_not_found_error"`

        - `BetaManagedAgentsVaultNotFoundDeploymentPausedReasonErrorObject object`

          A vault referenced by the deployment no longer exists.

          - `type: "vault_not_found_error"`

        - `BetaManagedAgentsFileNotFoundDeploymentPausedReasonErrorObject object`

          A file resource referenced by the deployment no longer exists.

          - `type: "file_not_found_error"`

        - `BetaManagedAgentsSessionResourceNotFoundDeploymentPausedReasonErrorObject object`

          A referenced resource no longer exists and its kind was not reported.

          - `type: "session_resource_not_found_error"`

        - `BetaManagedAgentsWorkspaceArchivedDeploymentPausedReasonErrorObject object`

          The deployment's workspace was archived.

          - `type: "workspace_archived_error"`

        - `BetaManagedAgentsOrganizationDisabledDeploymentPausedReasonErrorObject object`

          The deployment's organization is disabled.

          - `type: "organization_disabled_error"`

        - `BetaManagedAgentsMemoryStoreArchivedDeploymentPausedReasonErrorObject object`

          A memory store referenced by the deployment is archived.

          - `type: "memory_store_archived_error"`

        - `BetaManagedAgentsSkillNotFoundDeploymentPausedReasonErrorObject object`

          A skill referenced by the deployment's agent no longer exists.

          - `type: "skill_not_found_error"`

        - `BetaManagedAgentsVaultArchivedDeploymentPausedReasonErrorObject object`

          A vault referenced by the deployment is archived.

          - `type: "vault_archived_error"`

        - `BetaManagedAgentsUnknownDeploymentPausedReasonErrorObject object`

          An unrecognized error auto-paused the deployment. A fallback variant; matches a run whose `error.type` is `unknown_error`.

          - `type: "unknown_error"`

        - `BetaManagedAgentsSelfHostedResourcesUnsupportedDeploymentPausedReasonErrorObject object`

          The deployment configures resources, but its environment is self-hosted and cannot mount them.

          - `type: "self_hosted_resources_unsupported_error"`

        - `BetaManagedAgentsMCPEgressBlockedDeploymentPausedReasonErrorObject object`

          An MCP server host used by the deployment's agent is blocked by the environment's network policy.

          - `type: "mcp_egress_blocked_error"`

  - `resources: array of BetaManagedAgentsSessionResourceConfig`

    Resources attached to sessions created from this deployment. Echoes the input minus write-only credentials.

    - `BetaManagedAgentsGitHubRepositoryResourceConfig object`

      A GitHub repository mounted into each session's container. The authorization token is write-only and never returned.

      - `type: "github_repository"`

      - `url: string`

        GitHub URL of the repository.

      - `checkout: optional BetaManagedAgentsBranchCheckout or BetaManagedAgentsCommitCheckout or null`

        Branch or commit to check out. Defaults to the repository's default branch.

        - `BetaManagedAgentsBranchCheckout object`

          - `type: "branch"`

          - `name: string`

            Branch name to check out.

            minLength: 1, maxLength: 255

        - `BetaManagedAgentsCommitCheckout object`

          - `type: "commit"`

          - `sha: string`

            Full commit SHA to check out.

            minLength: 7, maxLength: 64, pattern: ^[0-9a-fA-F]+$

      - `mount_path: optional string or null`

        Mount path in the container. Defaults to `/workspace/<repo-name>`.

    - `BetaManagedAgentsFileResourceConfig object`

      A file mounted into each session's container.

      - `type: "file"`

      - `file_id: string`

        ID of a previously uploaded file.

      - `mount_path: optional string or null`

        Mount path in the container. Defaults to `/mnt/session/uploads/<file_id>`.

    - `BetaManagedAgentsMemoryStoreResourceConfig object`

      A memory store attached to each session created from this deployment.

      - `type: "memory_store"`

      - `memory_store_id: string`

        The memory store ID (`memstore_...`). Must belong to the caller's organization and workspace.

      - `access: optional "read_write" or "read_only" or null`

        Access mode for the mounted store. Defaults to `read_write`. `read_only` mounts the store as a read-only filesystem.

        - `"read_write"`

        - `"read_only"`

      - `instructions: optional string or null`

        Per-attachment guidance for the agent on how to use this store. Rendered into the memory section of the system prompt. Max 4096 chars.

  - `schedule: BetaManagedAgentsSchedule or null`

    Recurring cron schedule. When present, the deployment runs on this schedule; null means it runs only manually. The cron variant includes computed timestamps (upcoming run times and last run).

    - `type: "cron"`

    - `expression: string`

      5-field POSIX cron expression: minute hour day-of-month month day-of-week (e.g., "0 9 * * 1-5" for weekdays at 9am). Day-of-week is 0-7, where 0 and 7 both mean Sunday. Extended cron syntax (seconds or year fields, and the special characters L, W, #, and ?) is not supported, nor are predefined shortcuts such as @daily.

      minLength: 1, maxLength: 256

    - `timezone: string`

      IANA timezone identifier (e.g., "America/Los_Angeles", "UTC").

      minLength: 1

    - `last_run_at: optional string or null`

      Time the most recent scheduled run actually started. Null until one completes; preserved after the deployment is archived. Manual runs do not update this.

      format: date-time

    - `upcoming_runs_at: optional array of string`

      Up to 5 timestamps of upcoming cron occurrences. Non-empty for active and paused deployments (for a paused deployment, it reflects what the schedule would do if unpaused); empty once the deployment is archived (`archived_at` set). Each run is offset by a small per-schedule jitter, so it starts at or shortly after its listed time.

  - `status: BetaManagedAgentsDeploymentStatus`

    Computed status of the deployment: `active` or `paused`. Archived deployments report `active` with `archived_at` set.

    - `"active"`

      The deployment is active and can run sessions. Archived deployments also report this status; check `archived_at` to distinguish them.

    - `"paused"`

      The deployment is paused. Autonomous triggers are suppressed; manual runs are still permitted.

  - `updated_at: string`

    Time the deployment was last updated.

    format: date-time

  - `vault_ids: array of string`

    Vault IDs supplying stored credentials for sessions created from this deployment.

  - `budget: optional BetaManagedAgentsBudgetLimit or null`

    Spend ceiling stamped onto each session created from this deployment. Absent when no budget is set.

    - `type: "limit"`

    - `max_list_cost: BetaMonetaryAmount`

      Maximum list cost the session may accrue. List price is used regardless of any negotiated discount, so the cap triggers when or before the actual charge reaches this amount.

      - `amount: string`

        Amount in minor units of the currency, as an integer decimal string with no leading zeros: "2500" is $25.00 and "50" is fifty cents. It is a string rather than a number so that no floating-point rounding is ever applied.

        maxLength: 19, pattern: ^(0|[1-9]\d*)$

      - `currency: BetaCurrency`

        Uppercase ISO-4217 currency code. `USD` is the only currency currently supported; the accepted set is closed and grows only when a new currency is priced.
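
Because an archived deployment still reports `status: "active"`, a client has to check `archived_at` before trusting `status`. A minimal sketch of that ordering, assuming JSON null arrives as the literal word `null`; the function name `deployment_state` and its output labels are hypothetical.

```bash
# Hypothetical helper: derives a display state from three response fields.
# $1: status   $2: archived_at   $3: paused_reason.type (optional)
deployment_state() {
  if [ "$2" != null ]; then
    # Checked first: archived deployments also report "active".
    echo "archived"
  elif [ "$1" = paused ]; then
    # paused_reason is non-null exactly when status is "paused".
    echo "paused (${3:-null})"
  else
    echo "active"
  fi
}

deployment_state active null                  # active
deployment_state active 2026-03-15T10:00:00Z  # archived
deployment_state paused null manual           # paused (manual)
```

The arguments could be extracted from a response with a tool such as `jq`, whose `-r` option prints JSON null as `null`.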

## Example

```bash
curl https://api.anthropic.com/v1/deployments \
    -H 'Content-Type: application/json' \
    -H 'anthropic-version: 2026-10-21' \
    -H 'anthropic-beta: managed-agents-2026-04-01' \
    -H "Authorization: Bearer $ANTHROPIC_API_KEY" \
    -d '{
          "agent": {
            "id": "agent_011CZkYpogX7uDKUyvBTophP",
            "type": "agent"
          },
          "environment_id": "env_011CZkZ9X2dpNyB7HsEFoRfW",
          "initial_events": [
            {
              "content": [
                {
                  "text": "Compile yesterday'\''s orders into report.md.",
                  "type": "text"
                }
              ],
              "type": "user.message"
            }
          ],
          "name": "Daily order report",
          "schedule": {
            "expression": "0 9 * * 1-5",
            "timezone": "America/Los_Angeles",
            "type": "cron"
          }
        }'
```
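
The request above sends only the required fields and a schedule, while the sample response also shows `description`, `vault_ids`, and `budget`. The sketch here adds those optional fields and pins the agent version, reusing values from the sample response. The function names `deployment_body` and `create_deployment` are hypothetical.

```bash
# Hypothetical helper: the quoted heredoc avoids escaping the apostrophes.
deployment_body() {
  cat <<'JSON'
{
  "agent": {"type": "agent", "id": "agent_011CZkYpogX7uDKUyvBTophP", "version": 1},
  "environment_id": "env_011CZkZ9X2dpNyB7HsEFoRfW",
  "name": "Daily order report",
  "description": "Compiles yesterday's orders into a report every weekday morning.",
  "initial_events": [
    {
      "type": "user.message",
      "content": [{"type": "text", "text": "Compile yesterday's orders into report.md."}]
    }
  ],
  "schedule": {"type": "cron", "expression": "0 9 * * 1-5", "timezone": "America/Los_Angeles"},
  "vault_ids": ["vlt_011CZkZDLs7fYzm1hXNPeRjv"],
  "budget": {"type": "limit", "max_list_cost": {"amount": "2500", "currency": "USD"}}
}
JSON
}

# Hypothetical helper: pipes the body to curl, which reads it from stdin.
create_deployment() {
  deployment_body | curl https://api.anthropic.com/v1/deployments \
      -H 'Content-Type: application/json' \
      -H 'anthropic-version: 2026-10-21' \
      -H 'anthropic-beta: managed-agents-2026-04-01' \
      -H "Authorization: Bearer $ANTHROPIC_API_KEY" \
      --data-binary @-
}
```

Run `deployment_body` to inspect the payload, or `create_deployment` with `ANTHROPIC_API_KEY` set and your own IDs substituted to send it.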

### Response (200)

```json
{
  "id": "depl_011CZkZcDH3vPqd7xnEfwTai",
  "agent": {
    "id": "agent_011CZkYpogX7uDKUyvBTophP",
    "type": "agent",
    "version": 1
  },
  "archived_at": null,
  "async_tools": {
    "type": "disabled"
  },
  "created_at": "2026-03-15T10:00:00Z",
  "description": "Compiles yesterday's orders into a report every weekday morning.",
  "environment_id": "env_011CZkZ9X2dpNyB7HsEFoRfW",
  "initial_events": [
    {
      "content": [
        {
          "text": "Compile yesterday's orders into report.md.",
          "type": "text"
        }
      ],
      "type": "user.message"
    }
  ],
  "metadata": {},
  "name": "Daily order report",
  "paused_reason": null,
  "resources": [],
  "schedule": {
    "expression": "0 9 * * 1-5",
    "timezone": "America/Los_Angeles",
    "type": "cron",
    "last_run_at": "2026-03-16T16:00:09Z",
    "upcoming_runs_at": [
      "2026-03-17T16:00:00Z",
      "2026-03-18T16:00:00Z"
    ]
  },
  "status": "active",
  "type": "deployment",
  "updated_at": "2026-03-15T10:00:00Z",
  "vault_ids": [
    "vlt_011CZkZDLs7fYzm1hXNPeRjv"
  ],
  "budget": {
    "max_list_cost": {
      "amount": "2500",
      "currency": "USD"
    },
    "type": "limit"
  }
}
```
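
The `upcoming_runs_at` values in this response are in UTC, while the cron expression is evaluated in `America/Los_Angeles`. One way to confirm that they agree is to convert a timestamp back to the schedule's time zone. This sketch assumes GNU `date` and an installed time zone database; the function name `to_local` is hypothetical.

```bash
# Hypothetical helper, assumes GNU date: prints weekday and local time.
# $1: UTC timestamp   $2: time zone
to_local() {
  LC_ALL=C TZ="$2" date -d "$1" '+%a %H:%M'
}

to_local 2026-03-17T16:00:00Z America/Los_Angeles
```

Los Angeles is on daylight saving time (UTC-7) on that date, so 16:00 UTC corresponds to 09:00 on a Tuesday, which matches `0 9 * * 1-5`.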

## Example (Claude Platform on AWS)

```bash
curl https://aws-external-anthropic.$AWS_REGION.api.aws/v1/deployments \
    -H 'Content-Type: application/json' \
    -H 'anthropic-version: 2026-10-21' \
    -H 'anthropic-beta: managed-agents-2026-04-01' \
    --aws-sigv4 "aws:amz:$AWS_REGION:aws-external-anthropic" \
    --user "$AWS_ACCESS_KEY_ID:$AWS_SECRET_ACCESS_KEY" \
    -H "x-amz-security-token: $AWS_SESSION_TOKEN" \
    -H "anthropic-workspace-id: $ANTHROPIC_AWS_WORKSPACE_ID" \
    -d '{
          "agent": {
            "id": "agent_011CZkYpogX7uDKUyvBTophP",
            "type": "agent"
          },
          "environment_id": "env_011CZkZ9X2dpNyB7HsEFoRfW",
          "initial_events": [
            {
              "content": [
                {
                  "text": "Compile yesterday'\''s orders into report.md.",
                  "type": "text"
                }
              ],
              "type": "user.message"
            }
          ],
          "name": "Daily order report",
          "schedule": {
            "expression": "0 9 * * 1-5",
            "timezone": "America/Los_Angeles",
            "type": "cron"
          }
        }'
```

## Example (Google Cloud, Anthropic managed)

```bash
curl https://claude.googleapis.com/v1/projects/$ANTHROPIC_GOOGLE_CLOUD_PROJECT/locations/global/workspaces/$ANTHROPIC_GOOGLE_CLOUD_WORKSPACE_ID/invoke/v1/deployments \
    -H 'Content-Type: application/json' \
    -H 'anthropic-version: 2026-10-21' \
    -H 'anthropic-beta: managed-agents-2026-04-01' \
    -H "Authorization: Bearer $(gcloud auth application-default print-access-token)" \
    -d '{
          "agent": {
            "id": "agent_011CZkYpogX7uDKUyvBTophP",
            "type": "agent"
          },
          "environment_id": "env_011CZkZ9X2dpNyB7HsEFoRfW",
          "initial_events": [
            {
              "content": [
                {
                  "text": "Compile yesterday'\''s orders into report.md.",
                  "type": "text"
                }
              ],
              "type": "user.message"
            }
          ],
          "name": "Daily order report",
          "schedule": {
            "expression": "0 9 * * 1-5",
            "timezone": "America/Los_Angeles",
            "type": "cron"
          }
        }'
```