---
title: Create Enrollment URL
url: https://platform.claude.com/docs/en/api/beta/user_profiles/create_enrollment_url
---

# Create Enrollment URL

**POST** `/v1/user_profiles/{user_profile_id}/enrollment_url`

From Claude Platform on AWS, create a link that sends the profile's end customer to the Verification Portal.

On the Claude API, create an action URL instead. See [Send an end customer a link to the Verification Portal](https://platform.claude.com/docs/en/manage-claude/user-profiles-verification-portal?sdk=http) for when to create the link and what the end customer sees.

## Path parameters

- `user_profile_id: string`

  The ID of the user profile to create an enrollment URL for (`uprof_...`).
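
A minimal sketch of how the path parameter fits into the request path, with a check for the `uprof_` prefix so an empty or mistyped variable fails before any request is sent. The `enrollment_path` helper and the ID `uprof_example` are hypothetical, and the check covers only the prefix.

```bash
# Hypothetical helper: print the request path for a user profile ID.
# Assumption: any non-empty suffix after `uprof_` is accepted; only the prefix is checked.
enrollment_path() {
  case "$1" in
    uprof_?*)
      printf '/v1/user_profiles/%s/enrollment_url\n' "$1"
      ;;
    *)
      echo "expected a user profile ID starting with uprof_" >&2
      return 1
      ;;
  esac
}

# `uprof_example` is a made-up ID used only for illustration.
enrollment_path "uprof_example"
# prints /v1/user_profiles/uprof_example/enrollment_url
```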

## Headers

- `"anthropic-version": optional string`

  The version of the Claude API you want to use.

  See the [versioning documentation](https://platform.claude.com/docs/en/api/versioning?sdk=http) for details and the version history.

- `"anthropic-beta": optional array of AnthropicBeta`

  Optional header to specify the beta version(s) you want to use.

  - `string`

  - `"computer-use-2024-10-22"`

  - `"computer-use-2025-01-24"`

  - `"output-128k-2025-02-19"`

  - `"mcp-client-2025-04-04"`

  - `"mcp-client-2025-11-20"`

  - `"dev-full-thinking-2025-05-14"`

  - `"interleaved-thinking-2025-05-14"`

  - `"code-execution-2025-05-22"`

  - `"context-1m-2025-08-07"`

  - `"context-management-2025-06-27"`

  - `"model-context-window-exceeded-2025-08-26"`

  - `"fast-mode-2026-02-01"`

  - `"output-300k-2026-03-24"`

  - `"user-profiles-2026-03-24"`

  - `"user-profiles-2026-08-18"`

  - `"user-profiles-2026-09-04"`

  - `"advisor-tool-2026-03-01"`

  - `"managed-agents-2026-04-01"`

  - `"dreaming-2026-04-21"`

  - `"thinking-token-count-2026-05-13"`

  - `"server-side-fallback-2026-06-01"`

  - `"server-side-fallback-2026-07-01"`

  - `"fallback-credit-2026-06-01"`

  - `"fallback-credit-2026-07-01"`

  - `"agent-memory-2026-07-22"`

  - `"mid-conversation-tool-changes-2026-07-01"`

  - `"compact-2026-01-12"`

  - `"computer-use-2025-11-24"`

  - `"mcp-tunnels-2026-06-22"`

  - `"structured-outputs-2025-11-13"`

  - `"task-budgets-2026-03-13"`

  - `"thinking-display-updates-2026-08-18"`

  - `"mid-conversation-output-config-2026-07-01"`

  - `"thinking-binding-controls-2026-08-01"`

  - `"mid-conversation-system-clear-at-2026-08-21"`

  - `"compact-2026-09-04"`

  - `"inline-tools-2026-09-15"`

  - `"mcp-client-2026-09-15"`

  - `"ce-plugins-2026-09-01"`

  - `"spend-limit-reads-2026-09-26"`

  - `"telemetry-destinations-2026-08-11"`

  - `"webhooks-2026-10-07"`

  - `"admin-user-sign-out-2026-10-08"`

  - `"message-threads-2026-08-12"`

  - `"analytics-usage-cost-2026-08-24"`

  - `"experimental-claude-tag-2026-10-21"`

  - `"admin-ip-allowlist-2026-10-22"`

  - `"ce-claude-code-managed-settings-2026-10-06"`

  - `"ce-connectors-2026-09-16"`

  - `"ce-project-tags-2026-10-09"`

  - `"efs-2026-10-01"`

  - `"google-managed-data-controls-2026-09-01"`

  - `"mcp-client-2026-11-21"`

  - `"platform-efs-attestation-2026-11-05"`

  - `"resumption-2026-10-08"`

  - `"thinking-display-titles-2026-12-01"`

  - `"user-profiles-billing-2026-10-01"`

- `"anthropic-workspace-id": optional string`

  Optional header to select the Workspace for this request. The value is a Workspace ID (for example, `wrkspc_011CZkZaBF1tNoB5wlCeusgy`).

  This header is needed only for credentials that can act on more than one Workspace. A credential that belongs to a specific Workspace may omit it; if the header is sent, it must match that Workspace.
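
Because these headers are optional, a script may want to send each one only when it has a value. One possible sketch, assuming multiple beta names can be joined with commas in a single `anthropic-beta` header. The `build_headers` helper and the `ANTHROPIC_WORKSPACE_ID` variable are hypothetical, and the beta name is picked from the list only for illustration.

```bash
# Hypothetical helper: print request headers, one per line.
# Arguments are beta names; pass none to omit `anthropic-beta`.
build_headers() {
  printf 'anthropic-version: %s\n' '2026-10-21'

  # Hypothetical variable: set it only for credentials that span several Workspaces.
  if [ -n "${ANTHROPIC_WORKSPACE_ID:-}" ]; then
    printf 'anthropic-workspace-id: %s\n' "$ANTHROPIC_WORKSPACE_ID"
  fi

  # Assumption: beta names are sent as one comma-separated value.
  # The subshell keeps the IFS change from leaking into the caller.
  if [ "$#" -gt 0 ]; then
    (IFS=,; printf 'anthropic-beta: %s\n' "$*")
  fi
}

# Print the headers for a request that opts in to one beta.
build_headers "user-profiles-2026-09-04"
```

With curl 7.55.0 or later, piping this output into `curl -H @-` reads the headers from standard input.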

## Returns

- `BetaUserProfileEnrollmentURL object`

  A URL to give to the entity that a user profile represents, so that the entity can enroll in a program.

  - `type: "enrollment_url"`

    Object type. Always `enrollment_url`.

  - `expires_at: string`

    When this enrollment URL expires, in RFC 3339 format.

    format: date-time

  - `url: string`

    Enrollment URL to send to the end customer. Valid until `expires_at`.
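
If you store the URL before sending it, it may help to compare `expires_at` with the current time first. A minimal sketch, assuming the timestamp is in UTC with a trailing `Z`; the `enrollment_url_is_valid` helper is hypothetical.

```bash
# Hypothetical helper: succeed only if `expires_at` ($1) is later than now.
# $2 optionally overrides "now" as YYYYMMDDHHMMSS in UTC.
enrollment_url_is_valid() {
  # Assumption: the timestamp ends in `Z`. Other offsets are rejected, not converted.
  case "$1" in
    *Z) ;;
    *) echo "expected a UTC timestamp ending in Z" >&2; return 1 ;;
  esac

  # Keep the first 14 digits (date and time to the second), dropping any fractional seconds.
  expires=$(printf '%s\n' "$1" | tr -cd '0-9\n' | cut -c1-14)
  now=${2:-$(date -u +%Y%m%d%H%M%S)}
  [ "$now" -lt "$expires" ]
}

if enrollment_url_is_valid "2026-03-15T10:15:00Z"; then
  echo "still valid"
else
  echo "expired or unreadable; create a new enrollment URL"
fi
```

The helper fails closed: a timestamp in an unexpected form is treated as not valid.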

## Example

```bash
# Requires USER_PROFILE_ID and ANTHROPIC_API_KEY. The request has no body.
curl "https://api.anthropic.com/v1/user_profiles/$USER_PROFILE_ID/enrollment_url" \
    -X POST \
    -H 'Content-Length: 0' \
    -H 'anthropic-version: 2026-10-21' \
    -H "Authorization: Bearer $ANTHROPIC_API_KEY"
```

### Response (200)

```json
{
  "expires_at": "2026-03-15T10:15:00Z",
  "type": "enrollment_url",
  "url": "https://platform.claude.com/user-profiles/enrollment/M3J0bGJxZ2ppMnptbnB1"
}
```
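
To send the link, a script needs the `url` and `expires_at` values from this response. A dependency-free sketch, assuming a flat object whose string values contain no escape sequences; the `json_string_field` helper is hypothetical.

```bash
# Hypothetical helper: print the string value of key $1 from JSON on standard input.
# Assumption: the object is flat and its values contain no escaped characters.
json_string_field() {
  sed -n "s/.*\"$1\"[[:space:]]*:[[:space:]]*\"\([^\"]*\)\".*/\1/p"
}

# The sample response body, standing in for the output of the request.
response='{
  "expires_at": "2026-03-15T10:15:00Z",
  "type": "enrollment_url",
  "url": "https://platform.claude.com/user-profiles/enrollment/M3J0bGJxZ2ppMnptbnB1"
}'

url=$(printf '%s\n' "$response" | json_string_field url)
expires_at=$(printf '%s\n' "$response" | json_string_field expires_at)
printf 'Send %s before %s\n' "$url" "$expires_at"
```

Where `jq` is available, `jq -r '.url'` is the more robust choice because it parses the JSON instead of matching text.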

## Example (Claude Platform on AWS)

```bash
# Signs the request with AWS Signature Version 4 (requires curl 7.75.0 or later).
curl "https://aws-external-anthropic.$AWS_REGION.api.aws/v1/user_profiles/$USER_PROFILE_ID/enrollment_url" \
    -X POST \
    -H 'anthropic-version: 2026-10-21' \
    --aws-sigv4 "aws:amz:$AWS_REGION:aws-external-anthropic" \
    --user "$AWS_ACCESS_KEY_ID:$AWS_SECRET_ACCESS_KEY" \
    -H "x-amz-security-token: $AWS_SESSION_TOKEN" \
    -H "anthropic-workspace-id: $ANTHROPIC_AWS_WORKSPACE_ID"
```
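
AWS session tokens accompany temporary credentials only, so a script that also runs with long-term keys may need to send `x-amz-security-token` conditionally. A sketch of that variation, assuming the endpoint accepts both kinds of credentials; the `create_enrollment_url_aws` wrapper is hypothetical.

```bash
# Hypothetical wrapper: create an enrollment URL for the profile ID in $1.
create_enrollment_url_aws() {
  endpoint="https://aws-external-anthropic.$AWS_REGION.api.aws/v1/user_profiles/$1/enrollment_url"

  # Reuse the positional parameters as the curl argument list.
  set -- -X POST \
    -H 'anthropic-version: 2026-10-21' \
    --aws-sigv4 "aws:amz:$AWS_REGION:aws-external-anthropic" \
    --user "$AWS_ACCESS_KEY_ID:$AWS_SECRET_ACCESS_KEY" \
    -H "anthropic-workspace-id: $ANTHROPIC_AWS_WORKSPACE_ID"

  # Assumption: long-term keys are accepted without a session token.
  if [ -n "${AWS_SESSION_TOKEN:-}" ]; then
    set -- "$@" -H "x-amz-security-token: $AWS_SESSION_TOKEN"
  fi

  # --fail returns a non-zero exit status on HTTP errors (400 and above).
  curl --silent --show-error --fail "$@" "$endpoint"
}
```

Call it as `create_enrollment_url_aws "$USER_PROFILE_ID"` with the same environment variables set.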

## Example (Google Cloud, Anthropic managed)

```bash
# Authenticates with an access token from Application Default Credentials.
curl "https://claude.googleapis.com/v1/projects/$ANTHROPIC_GOOGLE_CLOUD_PROJECT/locations/global/claudeOrganization/invoke/v1/user_profiles/$USER_PROFILE_ID/enrollment_url" \
    -X POST \
    -H 'Content-Length: 0' \
    -H 'anthropic-version: 2026-10-21' \
    -H "Authorization: Bearer $(gcloud auth application-default print-access-token)"
```
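
The three example requests share the same path suffix and differ in base URL and authentication. A minimal sketch that factors out the base URL; the `enrollment_endpoint` helper, its platform labels, and the sample region and ID are hypothetical, and authentication still has to be added per platform.

```bash
# Hypothetical helper: print the full endpoint for platform $1 and profile ID $2.
# The labels `claude-api`, `aws`, and `gcp` are made up for this sketch.
enrollment_endpoint() {
  case "$1" in
    claude-api) base="https://api.anthropic.com" ;;
    aws) base="https://aws-external-anthropic.$AWS_REGION.api.aws" ;;
    gcp) base="https://claude.googleapis.com/v1/projects/$ANTHROPIC_GOOGLE_CLOUD_PROJECT/locations/global/claudeOrganization/invoke" ;;
    *) echo "unknown platform: $1" >&2; return 1 ;;
  esac
  printf '%s/v1/user_profiles/%s/enrollment_url\n' "$base" "$2"
}

# Placeholder region and ID, for illustration only.
AWS_REGION="us-east-1"
enrollment_endpoint aws "uprof_example"
# prints https://aws-external-anthropic.us-east-1.api.aws/v1/user_profiles/uprof_example/enrollment_url
```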