---
title: Create Environment
url: https://platform.claude.com/docs/en/api/beta/environments/create
---

# Create Environment

**POST** `/v1/environments`

Create a new environment with the specified configuration.
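
`name` is the only required body parameter. The following is a minimal sketch of the smallest request, reusing the URL and header values from the full example on this page. The function name `create_environment` is hypothetical, and the sketch assumes `ANTHROPIC_API_KEY` is set and the name needs no JSON escaping.

```bash
# Hypothetical helper: create an environment, sending only the required `name`.
# Assumes ANTHROPIC_API_KEY is set and $1 contains no quotes or backslashes.
create_environment() {
  # Passing -d makes curl send a POST request.
  curl https://api.anthropic.com/v1/environments \
      -H 'Content-Type: application/json' \
      -H 'anthropic-version: 2026-10-21' \
      -H 'anthropic-beta: managed-agents-2026-04-01' \
      -H "Authorization: Bearer $ANTHROPIC_API_KEY" \
      -d "{\"name\": \"$1\"}"
}
```

Call it as `create_environment scratch-env`. This page does not state which configuration applies when `config` is omitted, so check `config` in the response.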

## Headers

- `"anthropic-version": optional string`

  The version of the Claude API you want to use.

  See [versioning and version history](https://platform.claude.com/docs/en/api/versioning?sdk=http) for details.

- `"anthropic-beta": optional array of AnthropicBeta`

  Optional header that specifies one or more beta versions to use.

  - `string`

  - `"computer-use-2024-10-22"`

  - `"computer-use-2025-01-24"`

  - `"output-128k-2025-02-19"`

  - `"mcp-client-2025-04-04"`

  - `"mcp-client-2025-11-20"`

  - `"dev-full-thinking-2025-05-14"`

  - `"interleaved-thinking-2025-05-14"`

  - `"code-execution-2025-05-22"`

  - `"context-1m-2025-08-07"`

  - `"context-management-2025-06-27"`

  - `"model-context-window-exceeded-2025-08-26"`

  - `"fast-mode-2026-02-01"`

  - `"output-300k-2026-03-24"`

  - `"user-profiles-2026-03-24"`

  - `"user-profiles-2026-08-18"`

  - `"user-profiles-2026-09-04"`

  - `"advisor-tool-2026-03-01"`

  - `"managed-agents-2026-04-01"`

  - `"dreaming-2026-04-21"`

  - `"thinking-token-count-2026-05-13"`

  - `"server-side-fallback-2026-06-01"`

  - `"server-side-fallback-2026-07-01"`

  - `"fallback-credit-2026-06-01"`

  - `"fallback-credit-2026-07-01"`

  - `"agent-memory-2026-07-22"`

  - `"mid-conversation-tool-changes-2026-07-01"`

  - `"compact-2026-01-12"`

  - `"computer-use-2025-11-24"`

  - `"mcp-tunnels-2026-06-22"`

  - `"structured-outputs-2025-11-13"`

  - `"task-budgets-2026-03-13"`

  - `"thinking-display-updates-2026-08-18"`

  - `"mid-conversation-output-config-2026-07-01"`

  - `"thinking-binding-controls-2026-08-01"`

  - `"mid-conversation-system-clear-at-2026-08-21"`

  - `"compact-2026-09-04"`

  - `"inline-tools-2026-09-15"`

  - `"mcp-client-2026-09-15"`

  - `"ce-plugins-2026-09-01"`

  - `"spend-limit-reads-2026-09-26"`

  - `"telemetry-destinations-2026-08-11"`

  - `"webhooks-2026-10-07"`

  - `"admin-user-sign-out-2026-10-08"`

  - `"message-threads-2026-08-12"`

  - `"analytics-usage-cost-2026-08-24"`

  - `"experimental-claude-tag-2026-10-21"`

  - `"admin-ip-allowlist-2026-10-22"`

  - `"ce-claude-code-managed-settings-2026-10-06"`

  - `"ce-connectors-2026-09-16"`

  - `"ce-project-tags-2026-10-09"`

  - `"efs-2026-10-01"`

  - `"google-managed-data-controls-2026-09-01"`

  - `"mcp-client-2026-11-21"`

  - `"platform-efs-attestation-2026-11-05"`

  - `"resumption-2026-10-08"`

  - `"thinking-display-titles-2026-12-01"`

  - `"user-profiles-billing-2026-10-01"`

- `"anthropic-workspace-id": optional string`

  Optional header to select the Workspace for this request. The value is a Workspace ID (for example, `wrkspc_011CZkZaBF1tNoB5wlCeusgy`).

  Only needed for credentials that can act on more than one Workspace. A credential that belongs to a specific Workspace may omit it; if sent, it must match that Workspace.
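
The headers above can be assembled as in this minimal sketch. It assumes that multiple `anthropic-beta` values are sent as one comma-separated header. The helper name `print_headers` is hypothetical, and the pair of beta names is only illustrative.

```bash
# Hypothetical helper: print request headers, one per line.
# $1: Workspace ID, or '' to omit the header. Remaining arguments: beta names.
print_headers() {
  local workspace_id="$1"
  shift
  # Assumption: the beta array is encoded as a comma-separated value.
  # "$*" joins the remaining arguments with the first character of IFS.
  local IFS=','
  echo 'anthropic-version: 2026-10-21'
  echo "anthropic-beta: $*"
  # Send the Workspace header only when the caller selected a Workspace.
  if [ -n "$workspace_id" ]; then
    echo "anthropic-workspace-id: $workspace_id"
  fi
}

print_headers '' managed-agents-2026-04-01 mcp-client-2025-11-20
# anthropic-version: 2026-10-21
# anthropic-beta: managed-agents-2026-04-01,mcp-client-2025-11-20
```

With curl 7.55.0 or later, you can pipe this output into `curl -H @-`, which reads one header per line from standard input.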

## Body parameters

- `name: string`

  Human-readable name for the environment

  minLength: 1, maxLength: 256

- `config: optional BetaCloudConfigParams or BetaSelfHostedConfigParams or null`

  Environment configuration

  - `BetaCloudConfigParams object`

    Request parameters for `cloud` environment configuration.

    Fields default to null. On update, omitted fields keep their existing values.

    - `type: "cloud"`

      Environment type

    - `networking: optional BetaUnrestrictedNetwork or BetaLimitedNetworkParams or null`

      Network configuration policy. Omit on update to preserve the existing value.

      - `BetaUnrestrictedNetwork object`

        Unrestricted network access.

        - `type: "unrestricted"`

          Network policy type

      - `BetaLimitedNetworkParams object`

        Request parameters for limited network access.

        Fields default to null. On update, omitted fields keep their existing values.

        - `type: "limited"`

          Network policy type

        - `allow_mcp_servers: optional boolean or null`

          Permits outbound access to MCP server endpoints configured on the agent, beyond those listed in the `allowed_hosts` array. Defaults to `false`.

        - `allow_package_managers: optional boolean or null`

          Permits outbound access to public package registries (PyPI, npm, etc.) beyond those listed in the `allowed_hosts` array. Defaults to `false` on creation. Must be `true` when `packages` is specified.

        - `allowed_hosts: optional array of string or null`

          Specifies domains the container can reach.

    - `packages: optional BetaPackagesParams or null`

      Package manager configuration. Under `limited` networking, requires `networking.allow_package_managers` to be `true`. Omit on update to preserve the existing value.

      - `type: optional "packages"`

        Package configuration type

        default: packages

      - `apt: optional array of string or null`

        Ubuntu/Debian packages to install

      - `cargo: optional array of string or null`

        Rust packages to install

      - `gem: optional array of string or null`

        Ruby packages to install

      - `go: optional array of string or null`

        Go packages to install

      - `npm: optional array of string or null`

        Node.js packages to install

      - `pip: optional array of string or null`

        Python packages to install

  - `BetaSelfHostedConfigParams object`

    Request params for `self_hosted` environment configuration.

    - `type: "self_hosted"`

      Environment type

- `description: optional string or null`

  Optional description of the environment

  maxLength: 1024

- `metadata: optional map[string]`

  User-provided metadata key-value pairs

- `scope: optional "organization" or "account" or null`

  The visibility scope for this environment. `organization` makes the environment visible to all accounts. `account` restricts visibility to the owning account. API organizations support only `organization`; `account` is rejected. If omitted, the default depends on the organization type.

  - `"organization"`

  - `"account"`
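
Two of the rules above can be enforced before the request is sent: `name` must be 1 to 256 characters, and `packages` under `limited` networking requires `allow_package_managers` to be `true`. This minimal sketch builds a body that satisfies both. The helper name `limited_cloud_body` is hypothetical, it covers only `pip`, and it assumes the name and package names are ASCII and need no JSON escaping.

```bash
# Hypothetical helper: print a request body for a limited-network cloud environment.
# $1: environment name. Remaining arguments: optional pip packages.
# Assumes ASCII arguments with no quotes or backslashes.
limited_cloud_body() {
  local name="$1"
  local pip
  shift
  # Enforce minLength: 1 and maxLength: 256.
  if [ "${#name}" -lt 1 ] || [ "${#name}" -gt 256 ]; then
    echo 'name must be 1 to 256 characters' >&2
    return 1
  fi
  if [ "$#" -eq 0 ]; then
    # No packages: leave allow_package_managers at its default of false.
    printf '{"name":"%s","config":{"type":"cloud","networking":{"type":"limited"}}}\n' "$name"
    return 0
  fi
  # Quote each package and append a comma; ${pip%,} drops the trailing comma.
  pip=$(printf '"%s",' "$@")
  printf '{"name":"%s","config":{"type":"cloud","networking":{"type":"limited","allow_package_managers":true},"packages":{"pip":[%s]}}}\n' \
      "$name" "${pip%,}"
}

limited_cloud_body demo
# {"name":"demo","config":{"type":"cloud","networking":{"type":"limited"}}}
```

Deriving `allow_package_managers` from the package list keeps registry access closed unless the environment installs something.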

## Returns

- `BetaEnvironment object`

  Unified Environment resource for both cloud and self-hosted environments.

  - `type: "environment"`

    The type of object (always `environment`)

    default: environment

  - `id: string`

    Environment identifier (e.g., `env_...`)

  - `archived_at: string or null`

    RFC 3339 timestamp of when the environment was archived, or null if not archived

  - `config: BetaCloudConfig or BetaSelfHostedConfig`

    Environment configuration (either Anthropic Cloud or self-hosted)

    - `BetaCloudConfig object`

      `cloud` environment configuration.

      - `type: "cloud"`

        Environment type

      - `networking: BetaUnrestrictedNetwork or BetaLimitedNetwork`

        Network configuration policy.

        - `BetaUnrestrictedNetwork object`

          Unrestricted network access.

          - `type: "unrestricted"`

            Network policy type

        - `BetaLimitedNetwork object`

          Limited network access.

          - `type: "limited"`

            Network policy type

          - `allow_mcp_servers: boolean`

            Permits outbound access to MCP server endpoints configured on the agent, beyond those listed in the `allowed_hosts` array.

          - `allow_package_managers: boolean`

            Permits outbound access to public package registries (PyPI, npm, etc.) beyond those listed in the `allowed_hosts` array.

          - `allowed_hosts: array of string`

            Specifies domains the container can reach.

      - `packages: BetaPackages`

        Package manager configuration.

        - `type: optional "packages"`

          Package configuration type

          default: packages

        - `apt: array of string`

          Ubuntu/Debian packages to install

        - `cargo: array of string`

          Rust packages to install

        - `gem: array of string`

          Ruby packages to install

        - `go: array of string`

          Go packages to install

        - `npm: array of string`

          Node.js packages to install

        - `pip: array of string`

          Python packages to install

    - `BetaSelfHostedConfig object`

      Configuration for self-hosted environments.

      - `type: "self_hosted"`

        Environment type

  - `created_at: string`

    RFC 3339 timestamp of when the environment was created

  - `description: string or null`

    User-provided description for the environment; null when unset

  - `metadata: map[string]`

    User-provided metadata key-value pairs

  - `name: string`

    Human-readable name for the environment

  - `updated_at: string`

    RFC 3339 timestamp of when the environment was last updated

  - `scope: optional "organization" or "account"`

    The visibility scope for this environment. `organization` means visible to all accounts. `account` means visible only to the owning account.

    - `"organization"`

    - `"account"`
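
Because `config` is one of two shapes, callers typically branch on `config.type`, and on whether `archived_at` is null. This minimal sketch reads those fields with plain text matching. The helper name `describe_environment`, the labels `active`, `archived`, and `unknown`, and the shortened sample object are hypothetical, and it assumes `metadata` does not reuse keys such as `id` or `type`.

```bash
# Hypothetical helper: summarize a BetaEnvironment read from standard input.
# Assumes metadata does not contain keys that mimic `id`, `type`, or `archived_at`.
describe_environment() {
  local body id kind state
  # Remove spaces and newlines so compact and pretty-printed JSON match alike.
  body=$(tr -d ' \n')
  id=$(printf '%s\n' "$body" | sed -n 's/.*"id":"\(env_[^"]*\)".*/\1/p')
  case "$body" in
    *'"type":"self_hosted"'*) kind=self_hosted ;;
    *'"type":"cloud"'*) kind=cloud ;;
    *) kind=unknown ;;
  esac
  # archived_at is null until the environment is archived.
  case "$body" in
    *'"archived_at":null'*) state=active ;;
    *) state=archived ;;
  esac
  echo "$id $kind $state"
}

# Shortened, made-up sample object.
echo '{"id": "env_example", "archived_at": null, "config": {"type": "self_hosted"}}' |
    describe_environment
# env_example self_hosted active
```

Text matching avoids extra dependencies, but a JSON parser such as `jq` is safer when `metadata` holds arbitrary keys.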

## Errors

Each code below is the value of `error.details.error_code` in the response body.

In addition to these codes, any method can return the general [HTTP errors](https://platform.claude.com/docs/en/api/errors?sdk=http).

- `claude_code_key_creator_not_member` (HTTP status 400)

  The API key belongs to the Claude Code workspace, and the user who created it is no longer a member of the organization or of that workspace.

- `organization_on_hold` (HTTP status 400)

  Anthropic has disabled the organization for trust and safety reasons. An organization disabled for any other reason, such as billing, does not get this code. `appeal_url`, when present, is where the organization can appeal.

- `environment_create_disabled` (HTTP status 403)

  Anthropic has disabled environment creation for this organization. Existing environments still work.
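
Two of these codes share HTTP status 400, so the status alone does not identify the cause. This minimal sketch branches on `error.details.error_code` instead. The helper name `explain_create_error`, its messages, and the shortened sample body are hypothetical.

```bash
# Hypothetical helper: map an error response body ($1) to a suggested next step.
# Assumes `error_code` appears once in the body.
explain_create_error() {
  local code
  code=$(printf '%s\n' "$1" | sed -n 's/.*"error_code": *"\([^"]*\)".*/\1/p')
  case "$code" in
    claude_code_key_creator_not_member)
      echo 'key creator is no longer a member; use a different API key' ;;
    organization_on_hold)
      echo 'organization is on hold; see appeal_url if present' ;;
    environment_create_disabled)
      echo 'creation is disabled; use an existing environment' ;;
    *)
      # No code specific to this method: fall back to general error handling.
      echo 'handle as a general HTTP error' ;;
  esac
}

# Shortened, made-up error body.
explain_create_error '{"error": {"details": {"error_code": "environment_create_disabled"}}}'
# creation is disabled; use an existing environment
```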

## Example

```bash
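# Create a cloud environment with limited networking and two pip packages.
# allow_package_managers must be true because packages is specified.
curl https://api.anthropic.com/v1/environments \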
    -H 'Content-Type: application/json' \
    -H 'anthropic-version: 2026-10-21' \
    -H 'anthropic-beta: managed-agents-2026-04-01' \
    -H "Authorization: Bearer $ANTHROPIC_API_KEY" \
    -d '{
          "name": "python-data-analysis",
          "config": {
            "type": "cloud",
            "networking": {
              "type": "limited",
              "allow_package_managers": true,
              "allowed_hosts": [
                "api.example.com"
              ]
            },
            "packages": {
              "pip": [
                "pandas",
                "numpy"
              ]
            }
          },
          "description": "Python environment with data-analysis packages."
        }'
```

### Response (200)

```json
{
  "id": "env_011CZkZ9X2dpNyB7HsEFoRfW",
  "archived_at": null,
  "config": {
    "networking": {
      "allow_mcp_servers": false,
      "allow_package_managers": true,
      "allowed_hosts": [
        "api.example.com"
      ],
      "type": "limited"
    },
    "packages": {
      "apt": [],
      "cargo": [],
      "gem": [],
      "go": [],
      "npm": [],
      "pip": [
        "pandas",
        "numpy"
      ],
      "type": "packages"
    },
    "type": "cloud"
  },
  "created_at": "2026-03-15T10:00:00Z",
  "description": "Python environment with data-analysis packages.",
  "metadata": {},
  "name": "python-data-analysis",
  "type": "environment",
  "updated_at": "2026-03-15T10:00:00Z",
  "scope": "organization"
}
```
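
For comparison, a `self_hosted` configuration takes only `type`. This minimal sketch also sets `metadata` and `scope`. The function name, the environment name `on-prem-runner`, and the metadata pair are hypothetical; the URL and headers match the request above.

```bash
# Hypothetical helper: create a self-hosted environment.
# The name and metadata values are placeholders. Assumes ANTHROPIC_API_KEY is set.
create_self_hosted_environment() {
  # scope is "organization" because API organizations reject "account".
  curl https://api.anthropic.com/v1/environments \
      -H 'Content-Type: application/json' \
      -H 'anthropic-version: 2026-10-21' \
      -H 'anthropic-beta: managed-agents-2026-04-01' \
      -H "Authorization: Bearer $ANTHROPIC_API_KEY" \
      -d '{
            "name": "on-prem-runner",
            "config": {
              "type": "self_hosted"
            },
            "metadata": {
              "team": "data"
            },
            "scope": "organization"
          }'
}
```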

## Example (Claude Platform on AWS)

```bash
# Sign the request with AWS SigV4 (--aws-sigv4 requires curl 7.75.0 or later).
curl "https://aws-external-anthropic.$AWS_REGION.api.aws/v1/environments" \
    -H 'Content-Type: application/json' \
    -H 'anthropic-version: 2026-10-21' \
    -H 'anthropic-beta: managed-agents-2026-04-01' \
    --aws-sigv4 "aws:amz:$AWS_REGION:aws-external-anthropic" \
    --user "$AWS_ACCESS_KEY_ID:$AWS_SECRET_ACCESS_KEY" \
    -H "x-amz-security-token: $AWS_SESSION_TOKEN" \
    -H "anthropic-workspace-id: $ANTHROPIC_AWS_WORKSPACE_ID" \
    -d '{
          "name": "python-data-analysis",
          "config": {
            "type": "cloud",
            "networking": {
              "type": "limited",
              "allow_package_managers": true,
              "allowed_hosts": [
                "api.example.com"
              ]
            },
            "packages": {
              "pip": [
                "pandas",
                "numpy"
              ]
            }
          },
          "description": "Python environment with data-analysis packages."
        }'
```

## Example (Google Cloud, Anthropic managed)

```bash
# Authenticate with an access token from Application Default Credentials.
curl "https://claude.googleapis.com/v1/projects/$ANTHROPIC_GOOGLE_CLOUD_PROJECT/locations/global/workspaces/$ANTHROPIC_GOOGLE_CLOUD_WORKSPACE_ID/invoke/v1/environments" \
    -H 'Content-Type: application/json' \
    -H 'anthropic-version: 2026-10-21' \
    -H 'anthropic-beta: managed-agents-2026-04-01' \
    -H "Authorization: Bearer $(gcloud auth application-default print-access-token)" \
    -d '{
          "name": "python-data-analysis",
          "config": {
            "type": "cloud",
            "networking": {
              "type": "limited",
              "allow_package_managers": true,
              "allowed_hosts": [
                "api.example.com"
              ]
            },
            "packages": {
              "pip": [
                "pandas",
                "numpy"
              ]
            }
          },
          "description": "Python environment with data-analysis packages."
        }'
```
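
The Claude API, AWS, and Google Cloud examples send the same body and differ in URL and authentication. This minimal sketch selects the URL for each platform, using the URLs and environment variables from those examples. The helper name `environments_url` and the labels `api`, `aws`, and `gcp` are hypothetical.

```bash
# Hypothetical helper: print the Create Environment URL for a platform label ($1).
# Assumes the variables used by the selected platform are already set.
environments_url() {
  case "$1" in
    api)
      echo 'https://api.anthropic.com/v1/environments' ;;
    aws)
      echo "https://aws-external-anthropic.$AWS_REGION.api.aws/v1/environments" ;;
    gcp)
      echo "https://claude.googleapis.com/v1/projects/$ANTHROPIC_GOOGLE_CLOUD_PROJECT/locations/global/workspaces/$ANTHROPIC_GOOGLE_CLOUD_WORKSPACE_ID/invoke/v1/environments" ;;
    *)
      # Fail on an unrecognized label instead of guessing a URL.
      echo "unknown platform: $1" >&2
      return 1 ;;
  esac
}

environments_url api
# https://api.anthropic.com/v1/environments
```

The helper covers only the URL. Each platform still needs its own authentication options.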