---
title: Create External Key
url: https://platform.claude.com/docs/en/api/beta/organization/external_keys/create
---

# Create External Key

**POST** `/v1/organizations/external_keys`

Create an external key config owned by the caller's organization.

## Headers

- `"anthropic-version": optional string`

  The version of the Claude API you want to use.

  Read more about [versioning and our version history](https://platform.claude.com/docs/en/api/versioning?sdk=http).
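
Although the header is optional, pinning it in one place keeps every call on the same version. The following is a minimal sketch of a wrapper that does so. The function name `claude_post` and the `ANTHROPIC_VERSION` variable are hypothetical; the host, headers, and version value are copied from the curl example on this page.

```bash
# Version value copied from the curl examples on this page.
ANTHROPIC_VERSION='2026-10-21'

# Hypothetical helper: POST a JSON body to an API path with the pinned version.
# Assumes ANTHROPIC_API_KEY is already set in the environment.
claude_post() {
  local api_path="$1"
  local body="$2"
  curl "https://api.anthropic.com${api_path}" \
    -H 'Content-Type: application/json' \
    -H "anthropic-version: ${ANTHROPIC_VERSION}" \
    -H "Authorization: Bearer ${ANTHROPIC_API_KEY}" \
    -d "$body"
}
```

Call it as `claude_post /v1/organizations/external_keys "$body"`, where `$body` holds the JSON request body.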

## Body parameters

- `provider_config: BetaAWSExternalKeyConfig or BetaGCPExternalKeyConfig or BetaAzureExternalKeyConfigParam`

  KMS provider identity and auth coordinates.

  - `BetaAWSExternalKeyConfig object`

    - `type: "aws"`

    - `kms_arn: string`

      Full ARN of the AWS KMS key. On Claude Platform on AWS, alias ARNs are rejected, and your organization's own key must be a single-Region key.

      maxLength: 2048

    - `region: optional string or null`

      AWS region. Derived from `kms_arn` if omitted.

    - `role_arn: optional string or null`

      **Deprecated**: Leave this field out.

      IAM role ARN. This field is ignored.

  - `BetaGCPExternalKeyConfig object`

    - `type: "gcp"`

    - `key_name: string`

      Full resource name of the Cloud KMS key.

  - `BetaAzureExternalKeyConfigParam object`

    Azure Key Vault provider configuration.

    - `type: "azure"`

    - `key_name: string`

      Name of the key within the vault.

    - `tenant_id: string`

      Azure AD tenant ID.

    - `vault_uri: string`

      Key Vault data-plane URI: `https://{vault-name}.vault.azure.net` or `https://{hsm-name}.managedhsm.azure.net`.

    - `client_id: optional string or null`

      Azure AD application (client) ID. Omit to use Anthropic's multitenant app. Provide it only if you use a single-tenant app registration in the customer's directory.

- `display_name: optional string or null`

  Human-friendly display name.

  minLength: 1, maxLength: 255

- `geo: optional "us"`

  Data residency geo. Only `us` is supported.

- `user_profile_id: optional string or null`

  ID of the user profile to bind the key to. A user profile represents one of your customers, so bind each customer's key to that customer's user profile. Omit this field only for your organization's own key, never for a customer's. The binding is fixed at creation: you can't add or change it later. A bound key can only be attached to a Workspace that has the same user profile, and an unbound key can't be attached to a Workspace that has a user profile.
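
The three `provider_config` variants differ in `type` and in their required and optional fields. The following is a minimal sketch that assembles a request body for each one. The helper functions and the GCP and Azure values are hypothetical placeholders, and the sketch assumes the inputs contain no characters that need JSON escaping.

```bash
# Hypothetical helpers: each prints one provider_config variant with required fields only.
# Assumption: arguments contain no quotes or backslashes (nothing is JSON-escaped).
aws_provider() {
  printf '{"type":"aws","kms_arn":"%s"}' "$1"
}

gcp_provider() {
  printf '{"type":"gcp","key_name":"%s"}' "$1"
}

# Arguments: vault_uri, key_name, tenant_id. client_id is omitted,
# which selects Anthropic's multitenant app.
azure_provider() {
  printf '{"type":"azure","vault_uri":"%s","key_name":"%s","tenant_id":"%s"}' "$1" "$2" "$3"
}

# Wraps a provider_config in a request body.
# The optional second argument is the user profile ID to bind the key to.
request_body() {
  if [ -n "${2:-}" ]; then
    printf '{"provider_config":%s,"user_profile_id":"%s"}\n' "$1" "$2"
  else
    printf '{"provider_config":%s}\n' "$1"
  fi
}

# Your organization's own GCP key: no user profile (placeholder resource name).
request_body "$(gcp_provider 'projects/my-project/locations/us/keyRings/my-ring/cryptoKeys/my-key')"

# A customer's Azure key: bound to that customer's user profile (placeholder vault and tenant).
request_body \
  "$(azure_provider 'https://my-vault.vault.azure.net' 'my-key' '00000000-0000-0000-0000-000000000000')" \
  'uprof_01SDCCSbTxrXDpWc1phhtcfK'
```

For input you don't control, a JSON-aware tool is a safer way to build the body than `printf`.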

## Returns

- `BetaExternalKey object`

  Customer-managed encryption key (CMEK) external key config belonging to the caller's organization.

  Configs are organization-scoped, and Workspaces attach to a config. Once any Workspace references a config, its provider fields become effectively immutable, because existing encrypted data needs the config to be decrypted.

  - `type: "external_key"`

    default: external_key

  - `id: string`

    Identifier of the external key config: a tagged ID prefixed `ekey_`, or, on Claude Platform on AWS, an AWS KMS key's ARN.

  - `attachment: BetaExternalKeyAttachedAttachment or BetaExternalKeyUnattachedAttachment`

    Whether any Workspace uses this config to encrypt its data. Live and archived Workspaces count (an archived Workspace's data remains encrypted under the config); deleted ones do not. Only an `attached` config is used by the encryption path; an `unattached` config is inert and can be deleted.

    - `BetaExternalKeyAttachedAttachment object`

      - `type: "attached"`

        default: attached

    - `BetaExternalKeyUnattachedAttachment object`

      - `type: "unattached"`

        default: unattached

  - `created_at: string`

    format: date-time

  - `display_name: string or null`

    Human-friendly display name. Null if none was set.

  - `geo: string`

    Data residency geo. Selects the region this key is used in.

  - `provider_config: BetaAWSExternalKeyConfig or BetaGCPExternalKeyConfig or BetaAzureExternalKeyConfig`

    KMS provider identity and auth coordinates.

    - `BetaAWSExternalKeyConfig object`

      - `type: "aws"`

      - `kms_arn: string`

        Full ARN of the AWS KMS key. On Claude Platform on AWS, alias ARNs are rejected, and your organization's own key must be a single-Region key.

        maxLength: 2048

      - `region: optional string or null`

        AWS region. Derived from `kms_arn` if omitted.

      - `role_arn: optional string or null`

        **Deprecated**: Leave this field out.

        IAM role ARN. This field is ignored.

    - `BetaGCPExternalKeyConfig object`

      - `type: "gcp"`

      - `key_name: string`

        Full resource name of the Cloud KMS key.

    - `BetaAzureExternalKeyConfig object`

      - `type: "azure"`

      - `key_name: string`

        Name of the key within the vault.

      - `tenant_id: string`

        Azure AD tenant ID.

      - `vault_uri: string`

        Key Vault data-plane URI: `https://{vault-name}.vault.azure.net` or `https://{hsm-name}.managedhsm.azure.net`.

      - `client_id: optional string or null`

        Azure AD application (client) ID. Omit to use Anthropic's multitenant app. Provide it only if you use a single-tenant app registration in the customer's directory.

  - `updated_at: string`

    format: date-time

  - `user_profile_id: string or null`

    ID of the user profile the key is bound to, or null if the key is not bound to one. A key bound to a user profile can only be attached to a Workspace that has the same user profile. A key that isn't bound can only be attached to a Workspace that has no user profile.
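
The `user_profile_id` and `attachment` rules above reduce to two small checks. The following is a minimal sketch of that logic on the client side; the function names are hypothetical, and an empty string is assumed to stand for `null`. The server may apply further checks that this page does not describe.

```bash
# Hypothetical check: does the user profile rule allow this key on this Workspace?
# Arguments: the key's user_profile_id, the Workspace's user profile ID.
# Assumption: an empty string represents null (no user profile).
profile_allows_attach() {
  [ "$1" = "$2" ]
}

# Hypothetical check: is the config inert and deletable?
# Argument: the value of attachment.type.
is_deletable() {
  [ "$1" = 'unattached' ]
}

# An unbound key against a Workspace that has a user profile.
if profile_allows_attach '' 'uprof_01SDCCSbTxrXDpWc1phhtcfK'; then
  echo 'allowed'
else
  echo 'not allowed'  # prints "not allowed"
fi
```

A single equality test covers both rules: a bound key needs the same user profile on the Workspace, and an unbound key needs no user profile there.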

## Errors

Any method can also return the general [HTTP errors](https://platform.claude.com/docs/en/api/errors?sdk=http).

Each code below is the value of `error.details.error_code` in the response body.

- `user_profile_not_found` (HTTP status 400)

  The request depends on a user profile that does not exist in the organization or is no longer active. The request either names this user profile by ID, or names a resource, such as an External Key, that is bound to it.

- `sandbox_egress_restricted` (HTTP status 403)

  The request came from a Claude sandbox with restricted network access, and such sandboxes can't call this endpoint. Send the request from outside the sandbox, or from a sandbox with unrestricted network access.
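
A script can branch on these codes rather than on the HTTP status alone. The following is a minimal sketch; the function names and hint messages are hypothetical, and the sample body contains only the `error.details.error_code` path, not a full error response. It assumes `error_code` appears once in the body.

```bash
# Hypothetical helper: reads a JSON body on stdin and prints the error_code value.
# Assumption: "error_code" appears once; this is text matching, not JSON parsing.
read_error_code() {
  tr -d '\n' | sed -n 's/.*"error_code"[[:space:]]*:[[:space:]]*"\([^"]*\)".*/\1/p'
}

# Hypothetical helper: reads a JSON body on stdin and prints a next step.
explain_error() {
  case "$(read_error_code)" in
    user_profile_not_found)
      echo 'Check that the user profile exists and is active.' ;;
    sandbox_egress_restricted)
      echo 'Retry from outside the restricted sandbox.' ;;
    *)
      echo 'See the general HTTP errors.' ;;
  esac
}

# Trimmed, illustrative body.
printf '%s\n' '{"error":{"details":{"error_code":"user_profile_not_found"}}}' | explain_error
```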

## Example

```bash
# Register an AWS KMS key and bind it to a customer's user profile.
curl https://api.anthropic.com/v1/organizations/external_keys \
    -H 'Content-Type: application/json' \
    -H 'anthropic-version: 2026-10-21' \
    -H "Authorization: Bearer $ANTHROPIC_API_KEY" \
    -d '{
          "provider_config": {
            "kms_arn": "arn:aws:kms:us-east-1:111122223333:key/abcd1234-5678-90ab-cdef-000011112222",
            "type": "aws"
          },
          "display_name": "prod-us-key",
          "user_profile_id": "uprof_01SDCCSbTxrXDpWc1phhtcfK"
        }'
```

### Response (200)

```json
{
  "id": "ekey_01SDCCSbTxrXDpWc1phhtcfK",
  "attachment": {
    "type": "attached"
  },
  "created_at": "2024-10-30T23:58:27.427722Z",
  "display_name": "prod-us-key",
  "geo": "us",
  "provider_config": {
    "kms_arn": "arn:aws:kms:us-east-1:111122223333:key/abcd1234-5678-90ab-cdef-000011112222",
    "type": "aws",
    "region": "us-east-1",
    "role_arn": "arn:aws:iam::111122223333:role/anthropic-cmek"
  },
  "type": "external_key",
  "updated_at": "2024-10-30T23:58:27.427722Z",
  "user_profile_id": "uprof_01SDCCSbTxrXDpWc1phhtcfK"
}
```
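
A script usually needs the `id` and the attachment state from this response. The following is a minimal sketch that extracts both; the function names are hypothetical, the sample is a trimmed and illustrative body, and the patterns assume the field layout documented under Returns.

```bash
# Hypothetical helper: prints the top-level id from a response on stdin.
# The leading quote in "id" keeps it from matching user_profile_id or tenant_id.
read_key_id() {
  tr -d '\n' | sed -n 's/.*"id"[[:space:]]*:[[:space:]]*"\([^"]*\)".*/\1/p'
}

# Hypothetical helper: prints attachment.type from a response on stdin.
# Assumption: type is the first field inside the attachment object.
read_attachment() {
  tr -d '\n' | sed -n 's/.*"attachment"[[:space:]]*:[[:space:]]*{[[:space:]]*"type"[[:space:]]*:[[:space:]]*"\([a-z]*\)".*/\1/p'
}

# Trimmed, illustrative response body.
response='{
  "id": "ekey_01SDCCSbTxrXDpWc1phhtcfK",
  "attachment": {
    "type": "unattached"
  },
  "type": "external_key",
  "user_profile_id": "uprof_01SDCCSbTxrXDpWc1phhtcfK"
}'

key_id=$(printf '%s\n' "$response" | read_key_id)
attachment=$(printf '%s\n' "$response" | read_attachment)
echo "$key_id $attachment"  # prints "ekey_01SDCCSbTxrXDpWc1phhtcfK unattached"
```

Treat `id` as an opaque string: on Claude Platform on AWS it can be a KMS key ARN instead of an `ekey_` ID.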

## Example (Claude Platform on AWS)

```bash
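# Signs the request with SigV4. The x-amz-security-token header applies to temporary credentials.
curl "https://aws-external-anthropic.$AWS_REGION.api.aws/v1/organizations/external_keys" \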
    -H 'Content-Type: application/json' \
    -H 'anthropic-version: 2026-10-21' \
    --aws-sigv4 "aws:amz:$AWS_REGION:aws-external-anthropic" \
    --user "$AWS_ACCESS_KEY_ID:$AWS_SECRET_ACCESS_KEY" \
    -H "x-amz-security-token: $AWS_SESSION_TOKEN" \
    -H "anthropic-workspace-id: $ANTHROPIC_AWS_WORKSPACE_ID" \
    -d '{
          "provider_config": {
            "kms_arn": "arn:aws:kms:us-east-1:111122223333:key/abcd1234-5678-90ab-cdef-000011112222",
            "type": "aws"
          },
          "user_profile_id": "uprof_01SDCCSbTxrXDpWc1phhtcfK"
        }'
```
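
On Claude Platform on AWS, the `kms_arn` constraints can be checked before sending the request. The following is a minimal sketch, not the server's validation; the function name and messages are hypothetical. It relies on AWS multi-Region key IDs starting with `mrk-`, and it assumes that a key with no user profile ID is your organization's own key.

```bash
# Hypothetical pre-flight check. Prints the region on success, returns 1 on failure.
# Arguments: kms_arn, optional user_profile_id.
check_kms_arn() {
  local arn="$1"
  local user_profile_id="${2:-}"

  if [ "${#arn}" -gt 2048 ]; then
    echo 'kms_arn exceeds 2048 characters' >&2
    return 1
  fi

  case "$arn" in
    arn:*:kms:*:alias/*)
      echo 'alias ARNs are rejected' >&2
      return 1 ;;
    arn:*:kms:*:key/mrk-*)
      # Assumption: no user profile ID means the organization's own key.
      if [ -z "$user_profile_id" ]; then
        echo 'your own key must be a single-Region key' >&2
        return 1
      fi ;;
    arn:*:kms:*:key/*)
      ;;
    *)
      echo 'not a KMS key ARN' >&2
      return 1 ;;
  esac

  # The region is the fourth colon-separated field of the ARN.
  printf '%s\n' "$arn" | cut -d: -f4
}

check_kms_arn 'arn:aws:kms:us-east-1:111122223333:key/abcd1234-5678-90ab-cdef-000011112222'  # prints "us-east-1"
```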

## Example (Google Cloud, Anthropic managed)

```bash
# Authenticates with an access token from Application Default Credentials.
curl "https://claude.googleapis.com/v1/projects/$ANTHROPIC_GOOGLE_CLOUD_PROJECT/locations/global/claudeOrganization/invoke/v1/organizations/external_keys" \
    -H 'Content-Type: application/json' \
    -H 'anthropic-version: 2026-10-21' \
    -H "Authorization: Bearer $(gcloud auth application-default print-access-token)" \
    -d '{
          "provider_config": {
            "kms_arn": "arn:aws:kms:us-east-1:111122223333:key/abcd1234-5678-90ab-cdef-000011112222",
            "type": "aws"
          },
          "user_profile_id": "uprof_01SDCCSbTxrXDpWc1phhtcfK"
        }'
```
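
The three curl examples share the same path suffix and differ in host, path prefix, and authentication. The following is a minimal sketch that selects the URL per platform; the function name and the `anthropic`, `aws`, and `gcp` labels are hypothetical, while the URLs and environment variables are copied from the examples.

```bash
# Hypothetical helper: prints the endpoint URL for a platform label.
# The ${VAR:?} expansions stop with an error if a required variable is unset or empty.
external_keys_url() {
  local suffix='/v1/organizations/external_keys'
  case "$1" in
    anthropic)
      printf 'https://api.anthropic.com%s\n' "$suffix" ;;
    aws)
      printf 'https://aws-external-anthropic.%s.api.aws%s\n' "${AWS_REGION:?}" "$suffix" ;;
    gcp)
      printf 'https://claude.googleapis.com/v1/projects/%s/locations/global/claudeOrganization/invoke%s\n' \
        "${ANTHROPIC_GOOGLE_CLOUD_PROJECT:?}" "$suffix" ;;
    *)
      echo "unknown platform: $1" >&2
      return 1 ;;
  esac
}

external_keys_url anthropic  # prints "https://api.anthropic.com/v1/organizations/external_keys"
```

The helper covers only the URL; each platform still needs its own authentication flags and headers.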