---
title: Create External Storage
url: https://platform.claude.com/docs/en/api/beta/organization/external_storage/create
---

# Create External Storage

**POST** `/v1/organizations/external_storage`

Register a bucket in the organization's own cloud account. The storage is saved
with status `pending_configuration` and is verified when it is activated.

## Headers

- `"anthropic-version": optional string`

  The version of the Claude API you want to use.

  Read more about [versioning and our version history](https://platform.claude.com/docs/en/api/versioning?sdk=http).

- `"anthropic-beta": array of AnthropicBeta`

  This endpoint is in beta: requests must send `efs-2026-10-01` in this header.

  - `string`

  - `"computer-use-2024-10-22"`

  - `"computer-use-2025-01-24"`

  - `"output-128k-2025-02-19"`

  - `"mcp-client-2025-04-04"`

  - `"mcp-client-2025-11-20"`

  - `"dev-full-thinking-2025-05-14"`

  - `"interleaved-thinking-2025-05-14"`

  - `"code-execution-2025-05-22"`

  - `"context-1m-2025-08-07"`

  - `"context-management-2025-06-27"`

  - `"model-context-window-exceeded-2025-08-26"`

  - `"fast-mode-2026-02-01"`

  - `"output-300k-2026-03-24"`

  - `"user-profiles-2026-03-24"`

  - `"user-profiles-2026-08-18"`

  - `"user-profiles-2026-09-04"`

  - `"advisor-tool-2026-03-01"`

  - `"managed-agents-2026-04-01"`

  - `"dreaming-2026-04-21"`

  - `"thinking-token-count-2026-05-13"`

  - `"server-side-fallback-2026-06-01"`

  - `"server-side-fallback-2026-07-01"`

  - `"fallback-credit-2026-06-01"`

  - `"fallback-credit-2026-07-01"`

  - `"agent-memory-2026-07-22"`

  - `"mid-conversation-tool-changes-2026-07-01"`

  - `"compact-2026-01-12"`

  - `"computer-use-2025-11-24"`

  - `"mcp-tunnels-2026-06-22"`

  - `"structured-outputs-2025-11-13"`

  - `"task-budgets-2026-03-13"`

  - `"thinking-display-updates-2026-08-18"`

  - `"mid-conversation-output-config-2026-07-01"`

  - `"thinking-binding-controls-2026-08-01"`

  - `"mid-conversation-system-clear-at-2026-08-21"`

  - `"compact-2026-09-04"`

  - `"inline-tools-2026-09-15"`

  - `"mcp-client-2026-09-15"`

  - `"ce-plugins-2026-09-01"`

  - `"spend-limit-reads-2026-09-26"`

  - `"telemetry-destinations-2026-08-11"`

  - `"webhooks-2026-10-07"`

  - `"admin-user-sign-out-2026-10-08"`

  - `"message-threads-2026-08-12"`

  - `"analytics-usage-cost-2026-08-24"`

  - `"experimental-claude-tag-2026-10-21"`

  - `"admin-ip-allowlist-2026-10-22"`

  - `"ce-claude-code-managed-settings-2026-10-06"`

  - `"ce-connectors-2026-09-16"`

  - `"ce-project-tags-2026-10-09"`

  - `"efs-2026-10-01"`

  - `"google-managed-data-controls-2026-09-01"`

  - `"mcp-client-2026-11-21"`

  - `"platform-efs-attestation-2026-11-05"`

  - `"resumption-2026-10-08"`

  - `"thinking-display-titles-2026-12-01"`

  - `"user-profiles-billing-2026-10-01"`

## Body parameters

- `provider_config: BetaAWSExternalStorageConfigParam or BetaGCPExternalStorageConfigParam`

  - `BetaAWSExternalStorageConfigParam object`

    An Amazon S3 bucket.

    - `type: "aws"`

    - `account_id: string`

      12-digit ID of the AWS account that owns the bucket.

    - `bucket_name: string`

      The bucket's name, without `s3://`: 3 to 63 lower-case letters, digits and hyphens, starting and ending with a letter or digit.

    - `region: string`

      The bucket's AWS region. Activating the storage fails if Anthropic can't use buckets in that region.

  - `BetaGCPExternalStorageConfigParam object`

    A Google Cloud Storage bucket.

    - `type: "gcp"`

    - `bucket_name: string`

      The bucket's name, without `gs://`: 3 to 63 lower-case letters, digits and hyphens, starting and ending with a letter or digit. It can't start with `goog` or contain `google`.

    - `project_number: string`

      Project number, not project ID, of the Google Cloud project that holds the bucket.

    - `region: string`

      The bucket's Google Cloud region, such as `us-east5`: one of the single regions that the setup guide lists. Dual-regions and multi-regions aren't supported.

- `display_name: optional string or null`

  Human-friendly display name.

  minLength: 1, maxLength: 255

- `user_profile_id: optional string or null`

  The user profile to bind the storage to. It can't be changed later. The storage can be attached only to Workspaces with this profile, and the bucket's setup must name the same ID.
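
The `bucket_name` and `account_id` rules above can be checked locally before sending a request. The following is a minimal sketch of such a check. The helper names `valid_bucket_name` and `valid_aws_account_id` and the sample name `my-google-bucket` are hypothetical, and the API may apply checks beyond the rules listed here.

```bash
# Hypothetical helper: succeeds if the name follows the bucket_name rules.
# Usage: valid_bucket_name <aws|gcp> <name>
valid_bucket_name() {
  # 3 to 63 characters: one leading and one trailing letter or digit,
  # with 1 to 61 letters, digits or hyphens in between.
  printf '%s\n' "$2" | LC_ALL=C grep -Eqx '[a-z0-9][a-z0-9-]{1,61}[a-z0-9]' || return 1

  # GCP names also can't start with "goog" or contain "google".
  if [ "$1" = gcp ]; then
    case "$2" in
      goog* | *google*) return 1 ;;
    esac
  fi
  return 0
}

# Hypothetical helper: succeeds if the argument is exactly 12 digits.
valid_aws_account_id() {
  printf '%s\n' "$1" | LC_ALL=C grep -Eqx '[0-9]{12}'
}

valid_bucket_name aws acme-safety-retention && echo "name ok"  # prints "name ok"
valid_bucket_name gcp my-google-bucket || echo "rejected"      # prints "rejected"
valid_aws_account_id 111122223333 && echo "account ok"         # prints "account ok"
```

The sketch doesn't check `region`, because the supported regions aren't listed on this page.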

## Returns

- `BetaExternalStorage object`

  A storage bucket in the organization's own cloud account. Anthropic writes
  inference data to it from each Workspace it is attached to.

  - `type: "external_storage"`

    default: external_storage

  - `id: string`

    The External Storage ID, which starts with `estrg_`. Through Claude Platform on AWS, storage whose `provider_config.type` is `aws` has its bucket ARN as its ID instead: `arn:<partition>:s3:::<bucket_name>`, where `<partition>` is the partition of the bucket's region.

  - `created_at: string`

    format: date-time

  - `display_name: string or null`

    Human-friendly display name. Null if none was set.

  - `provider_config: BetaAWSExternalStorageConfig or BetaGCPExternalStorageConfig`

    - `BetaAWSExternalStorageConfig object`

      An Amazon S3 bucket.

      - `type: "aws"`

        default: aws

      - `account_id: string`

        12-digit ID of the AWS account that owns the bucket.

      - `bucket_name: string`

        The bucket's name, without `s3://`.

      - `region: string`

        The bucket's AWS region.

    - `BetaGCPExternalStorageConfig object`

      A Google Cloud Storage bucket.

      - `type: "gcp"`

        default: gcp

      - `bucket_name: string`

        The bucket's name, without `gs://`.

      - `project_number: string`

        Number of the Google Cloud project that holds the bucket.

      - `region: string`

        The bucket's Google Cloud region.

  - `setup_template_version: string or null`

    The version of Anthropic's setup template that the storage matched at activation, based on the IAM role names it was found to use. Null if no version was recorded, such as for storage that isn't activated yet or isn't on S3.

  - `status: BetaPendingConfigurationExternalStorageStatus or BetaAvailableExternalStorageStatus or BetaActiveExternalStorageStatus or BetaDrainingExternalStorageStatus`

    - `BetaPendingConfigurationExternalStorageStatus object`

      The storage isn't verified yet.

      - `type: "pending_configuration"`

        default: pending_configuration

    - `BetaAvailableExternalStorageStatus object`

      The storage is verified, no Workspace has it attached, and Anthropic doesn't use
      the bucket.

      - `type: "available"`

        default: available

      - `healthy: boolean`

        Whether the bucket passed its latest recorded check. It can stay `true` after the bucket stops working, so don't use it for monitoring.

      - `last_checked_at: string`

        When the bucket's latest recorded check ran, in RFC 3339.

        format: date-time

    - `BetaActiveExternalStorageStatus object`

      At least one Workspace has the storage attached.

      - `type: "active"`

        default: active

      - `healthy: boolean`

        Whether the bucket passed its latest recorded check. It can stay `true` after the bucket stops working, so don't use it for monitoring.

      - `last_checked_at: string`

        When the bucket's latest recorded check ran, in RFC 3339.

        format: date-time

    - `BetaDrainingExternalStorageStatus object`

      No Workspace has the storage attached. A Workspace can attach it again, unless
      `removal_started` is true.

      - `type: "draining"`

        default: draining

      - `healthy: boolean`

        Whether the bucket passed its latest recorded check. It can stay `true` after the bucket stops working, so don't use it for monitoring.

      - `last_checked_at: string`

        When the bucket's latest recorded check ran, in RFC 3339.

        format: date-time

      - `removal_started: boolean`

        True once a delete has started removing this storage. Removal can't be undone: the storage can no longer be attached, and another delete finishes the removal.

        default: false

  - `updated_at: string`

    format: date-time

  - `user_profile_id: string or null`

    The user profile the storage is bound to, or null.

## Errors

Each code below is the value of `error.details.error_code` in the response body.

Like any method, this one can also return the general [HTTP errors](https://platform.claude.com/docs/en/api/errors?sdk=http).

- `access_transparency_required` (HTTP status 400)

  The request needs Access Transparency, which is off, and the request can't turn it on. The error's `message` says what to do next.

- `grant_required` (HTTP status 400)

  Anthropic has not approved External Storage for the organization, for the Workspace, or (when the storage is bound to a user profile) for that user profile. Contact your Anthropic account team.

- `organization_not_eligible` (HTTP status 400)

  The feature isn't offered to this organization. The error's `message` either names the kind of organization or says to contact your Anthropic account team.

- `provider_not_allowed` (HTTP status 400)

  The request can't use External Storage on this cloud provider. The error's `message` says why.

- `unsupported_region` (HTTP status 400)

  `provider_config.region` is not a region where External Storage is available.

- `user_profile_not_found` (HTTP status 400)

  The request depends on a user profile that does not exist in the organization or is no longer active. The request either names this user profile by ID, or names a resource, such as an External Key, that is bound to it.

- `sandbox_egress_restricted` (HTTP status 403)

  The request came from a Claude sandbox with restricted network access, which is not allowed to make this request. Send it from outside the sandbox, or from a sandbox with unrestricted network access.

- `storage_already_registered` (HTTP status 409)

  The organization has already registered this bucket as External Storage and has not deleted it. List the organization's External Storage to find it.

- `authorization_check_unavailable` (HTTP status 503)

  One of the organization's approvals from Anthropic could not be read right now, so nothing was done. Retry, after the `Retry-After` delay if the response gives one.
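
Only one of the codes above calls for a plain retry; the others need a change first. The following sketch maps each code to a next step and reads the retry delay from the response headers. The helpers `next_step` and `retry_delay`, the step labels they print, and the 5-second fallback are hypothetical, and it is assumed that `Retry-After` is given in seconds.

```bash
# Hypothetical helper: maps error.details.error_code to an illustrative next step.
next_step() {
  case "$1" in
    authorization_check_unavailable) echo retry ;;
    storage_already_registered) echo list_existing_storage ;;
    grant_required) echo contact_account_team ;;
    unsupported_region | user_profile_not_found) echo fix_request ;;
    sandbox_egress_restricted) echo send_from_elsewhere ;;
    # The remaining codes, and unknown ones, defer to the error's message.
    *) echo read_message ;;
  esac
}

# Hypothetical helper: reads response headers on stdin and prints the delay.
# Assumption: Retry-After is in seconds; otherwise fall back to 5 seconds.
retry_delay() {
  delay=$(tr -d '\r' | sed -n 's/^[Rr]etry-[Aa]fter: *\([0-9][0-9]*\) *$/\1/p' | tail -n 1)
  echo "${delay:-5}"
}

next_step authorization_check_unavailable                  # prints "retry"
printf 'HTTP/2 503\r\nretry-after: 30\r\n' | retry_delay   # prints "30"
```

To feed these helpers from a real call, save the headers with `curl -D headers.txt` and, with `jq` installed, extract the code from the body with `jq -r '.error.details.error_code'`.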

## Example

```bash
curl https://api.anthropic.com/v1/organizations/external_storage \
    -H 'Content-Type: application/json' \
    -H 'anthropic-version: 2026-10-21' \
    -H 'anthropic-beta: efs-2026-10-01' \
    -H "Authorization: Bearer $ANTHROPIC_API_KEY" \
    -d '{
          "provider_config": {
            "account_id": "111122223333",
            "bucket_name": "acme-safety-retention",
            "region": "us-east-1",
            "type": "aws"
          },
          "user_profile_id": "uprof_01SDCCSbTxrXDpWc1phhtcfK"
        }'
```

### Response (200)

```json
{
  "id": "estrg_01SDCCSbTxrXDpWc1phhtcfK",
  "created_at": "2024-10-30T23:58:27.427722Z",
  "display_name": "display_name",
  "provider_config": {
    "account_id": "111122223333",
    "bucket_name": "acme-safety-retention",
    "region": "us-east-1",
    "type": "aws"
  },
  "setup_template_version": "2",
  "status": {
    "type": "pending_configuration"
  },
  "type": "external_storage",
  "updated_at": "2024-10-30T23:58:27.427722Z",
  "user_profile_id": "uprof_01SDCCSbTxrXDpWc1phhtcfK"
}
```
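
A Google Cloud Storage bucket uses the same endpoint and headers with a different `provider_config`. Here is a sketch of that request, wrapped in a hypothetical `create_gcp_storage` function; the project number and display name are placeholder values.

```bash
# Hypothetical wrapper around the same endpoint, for a GCP bucket.
# Placeholders: project_number (the number, not the project ID) and display_name.
create_gcp_storage() {
  curl https://api.anthropic.com/v1/organizations/external_storage \
      -H 'Content-Type: application/json' \
      -H 'anthropic-version: 2026-10-21' \
      -H 'anthropic-beta: efs-2026-10-01' \
      -H "Authorization: Bearer $ANTHROPIC_API_KEY" \
      -d '{
            "provider_config": {
              "bucket_name": "acme-safety-retention",
              "project_number": "123456789012",
              "region": "us-east5",
              "type": "gcp"
            },
            "display_name": "Safety retention (GCP)"
          }'
}
```

Replace the placeholders, set `ANTHROPIC_API_KEY`, and run `create_gcp_storage`. This request omits the optional `user_profile_id`, so the storage isn't bound to a user profile.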

## Example (Claude Platform on AWS)

```bash
curl https://aws-external-anthropic.$AWS_REGION.api.aws/v1/organizations/external_storage \
    -H 'Content-Type: application/json' \
    -H 'anthropic-version: 2026-10-21' \
    -H 'anthropic-beta: efs-2026-10-01' \
    --aws-sigv4 "aws:amz:$AWS_REGION:aws-external-anthropic" \
    --user "$AWS_ACCESS_KEY_ID:$AWS_SECRET_ACCESS_KEY" \
    -H "x-amz-security-token: $AWS_SESSION_TOKEN" \
    -H "anthropic-workspace-id: $ANTHROPIC_AWS_WORKSPACE_ID" \
    -d '{
          "provider_config": {
            "account_id": "111122223333",
            "bucket_name": "acme-safety-retention",
            "region": "us-east-1",
            "type": "aws"
          },
          "user_profile_id": "uprof_01SDCCSbTxrXDpWc1phhtcfK"
        }'
```
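
Through Claude Platform on AWS, the `id` of `aws` storage is the bucket ARN rather than an `estrg_` value. The sketch below builds the ARN you might expect from a region and bucket name. The `expected_storage_id` helper is hypothetical, and its region-to-partition mapping is a simplified assumption that covers only the commercial, China and GovCloud partitions.

```bash
# Hypothetical helper: prints arn:<partition>:s3:::<bucket_name>.
# Usage: expected_storage_id <region> <bucket_name>
expected_storage_id() {
  # Assumption: simplified mapping from region prefix to AWS partition.
  case "$1" in
    cn-*) partition=aws-cn ;;
    us-gov-*) partition=aws-us-gov ;;
    *) partition=aws ;;
  esac
  printf 'arn:%s:s3:::%s\n' "$partition" "$2"
}

# prints "arn:aws:s3:::acme-safety-retention"
expected_storage_id us-east-1 acme-safety-retention
```

In practice, prefer the `id` that the API returns over a computed value.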