---
title: Create Federation Issuer
url: https://platform.claude.com/docs/en/api/beta/organization/federation/issuers/create
---

# Create Federation Issuer

**POST** `/v1/organizations/federation_issuers`

**Requires an OAuth access token with the `org:admin` scope**, from `ant auth login --scope org:admin` or a workload identity federation rule; Admin API keys are not accepted. See [Manage WIF with the Admin API](https://platform.claude.com/docs/en/manage-claude/wif-admin-api?sdk=http).

Register an OIDC issuer that Anthropic will trust for workload identity
federation in your organization.

The `jwks` field controls how the issuer's signing keys are obtained and
takes one of three shapes selected by `type`:

- `discovery`: resolve keys through OIDC discovery.
- `explicit_url`: fetch keys from a fixed JWKS URL.
- `inline`: provide a static key set.

When `jwks.type` is `discovery` and no `discovery_base` is set, the issuer
URL must be publicly reachable over HTTPS so Anthropic can fetch the
discovery document. For `explicit_url` and `inline` modes, the issuer URL
is only matched as the JWT's `iss` claim and is not fetched.
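A minimal sketch of one request body per `jwks` shape. The `issuer_body` helper, the `internal-idp` and `offline-idp` names, the `example` hostnames, and the JWK values are hypothetical placeholders, and the helper assumes its arguments need no JSON escaping.

```bash
# Hypothetical helper: print a request body from a name, an issuer URL,
# and a jwks object. Assumes the arguments need no JSON escaping.
issuer_body() {
  printf '{"name":"%s","issuer_url":"%s","jwks":%s}\n' "$1" "$2" "$3"
}

# discovery: the issuer URL is fetched, so it must be public HTTPS.
issuer_body github-actions https://token.actions.githubusercontent.com \
  '{"type":"discovery"}'

# explicit_url: only the JWKS URL is fetched (placeholder hosts).
issuer_body internal-idp https://idp.internal.example \
  '{"type":"explicit_url","url":"https://keys.example.com/jwks.json"}'

# inline: nothing is fetched; x and y are placeholders, not a real public key.
issuer_body offline-idp https://offline.example \
  '{"type":"inline","keys":[{"kty":"EC","crv":"P-256","kid":"key-1","x":"PLACEHOLDER","y":"PLACEHOLDER"}]}'
```

Because `inline` keys are static, they stay valid only as long as the issuer keeps signing with those keys.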

## Headers

- `"anthropic-version": optional string`

  The version of the Claude API you want to use.

  Read more about [versioning and the version history](https://platform.claude.com/docs/en/api/versioning?sdk=http).

- `"anthropic-beta": optional array of AnthropicBeta`

  Optional header to specify the beta version(s) you want to use.

  - `string`

  - `"computer-use-2024-10-22"`

  - `"computer-use-2025-01-24"`

  - `"output-128k-2025-02-19"`

  - `"mcp-client-2025-04-04"`

  - `"mcp-client-2025-11-20"`

  - `"dev-full-thinking-2025-05-14"`

  - `"interleaved-thinking-2025-05-14"`

  - `"code-execution-2025-05-22"`

  - `"context-1m-2025-08-07"`

  - `"context-management-2025-06-27"`

  - `"model-context-window-exceeded-2025-08-26"`

  - `"fast-mode-2026-02-01"`

  - `"output-300k-2026-03-24"`

  - `"user-profiles-2026-03-24"`

  - `"user-profiles-2026-08-18"`

  - `"user-profiles-2026-09-04"`

  - `"advisor-tool-2026-03-01"`

  - `"managed-agents-2026-04-01"`

  - `"dreaming-2026-04-21"`

  - `"thinking-token-count-2026-05-13"`

  - `"server-side-fallback-2026-06-01"`

  - `"server-side-fallback-2026-07-01"`

  - `"fallback-credit-2026-06-01"`

  - `"fallback-credit-2026-07-01"`

  - `"agent-memory-2026-07-22"`

  - `"mid-conversation-tool-changes-2026-07-01"`

  - `"compact-2026-01-12"`

  - `"computer-use-2025-11-24"`

  - `"mcp-tunnels-2026-06-22"`

  - `"structured-outputs-2025-11-13"`

  - `"task-budgets-2026-03-13"`

  - `"thinking-display-updates-2026-08-18"`

  - `"mid-conversation-output-config-2026-07-01"`

  - `"thinking-binding-controls-2026-08-01"`

  - `"mid-conversation-system-clear-at-2026-08-21"`

  - `"compact-2026-09-04"`

  - `"inline-tools-2026-09-15"`

  - `"mcp-client-2026-09-15"`

  - `"ce-plugins-2026-09-01"`

  - `"spend-limit-reads-2026-09-26"`

  - `"telemetry-destinations-2026-08-11"`

  - `"webhooks-2026-10-07"`

  - `"admin-user-sign-out-2026-10-08"`

  - `"message-threads-2026-08-12"`

  - `"analytics-usage-cost-2026-08-24"`

  - `"experimental-claude-tag-2026-10-21"`

  - `"admin-ip-allowlist-2026-10-22"`

  - `"ce-claude-code-managed-settings-2026-10-06"`

  - `"ce-connectors-2026-09-16"`

  - `"ce-project-tags-2026-10-09"`

  - `"efs-2026-10-01"`

  - `"google-managed-data-controls-2026-09-01"`

  - `"mcp-client-2026-11-21"`

  - `"platform-efs-attestation-2026-11-05"`

  - `"resumption-2026-10-08"`

  - `"thinking-display-titles-2026-12-01"`

  - `"user-profiles-billing-2026-10-01"`
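A small sketch of sending several beta names in one header, assuming the header accepts a comma-separated list. The `beta_header` helper is hypothetical, and the two names are picked arbitrarily from the list; this page does not say either is needed for this endpoint.

```bash
# Hypothetical helper: join beta names with commas into one header line.
# The subshell keeps the IFS change from leaking into the caller.
beta_header() {
  ( IFS=,; printf 'anthropic-beta: %s\n' "$*" )
}

# Arbitrary example values; pass the result to curl with -H "$(beta_header ...)".
beta_header mcp-client-2025-11-20 context-management-2025-06-27
```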

## Body parameters

- `issuer_url: string`

  The value that the `iss` claim of incoming JWTs must match exactly.

  minLength: 1

- `name: string`

  Slug identifier (lowercase letters, digits, and hyphens). Must be unique within the organization; a duplicate name returns 409.

  minLength: 1, maxLength: 255

- `check_jti: optional boolean or null`

  Whether the jwt-bearer exchange enforces JTI single-use (replay protection) for tokens from this issuer. Defaults to true. Applies only to assertions carrying a `jti` claim; tokens without one are accepted without single-use enforcement.

- `jwks: optional BetaJWKSDiscovery or BetaJWKSExplicitURL or BetaJWKSInline`

  How signing keys are obtained. Defaults to OIDC discovery.

  - `BetaJWKSDiscovery object`

    JWKS via the issuer's OIDC discovery document.

    - `type: "discovery"`

    - `ca_cert_pem: optional string or null`

      Optional custom CA (PEM) for TLS verification of the JWKS fetch.

      maxLength: 8192

    - `discovery_base: optional string or null`

      Base URL used for OIDC discovery. Set it when the discovery URL differs from `issuer_url`.

  - `BetaJWKSExplicitURL object`

    JWKS fetched from a fixed endpoint.

    - `type: "explicit_url"`

    - `url: string`

      JWKS endpoint.

      minLength: 1

    - `ca_cert_pem: optional string or null`

      Optional custom CA (PEM) for TLS verification of the JWKS fetch.

      maxLength: 8192

  - `BetaJWKSInline object`

    JWKS supplied directly; no network fetch.

    - `type: "inline"`

    - `keys: array of map[unknown]`

      Inline JWK objects.

      minItems: 1

- `max_jwt_lifetime_seconds: optional number or null`

  Maximum allowed iat→exp spread for assertions from this issuer (1-176400 seconds, i.e. up to 49h). Defaults to 3600 (1h). Assertions must carry both `iat` and `exp`; a missing `iat` is rejected.

  minimum: 1, maximum: 176400
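To choose a `max_jwt_lifetime_seconds` value, it can help to measure the `exp - iat` spread of a sample token from the issuer. The sketch below is a local approximation of that rule, not Anthropic's validation logic. The `jwt_payload` and `check_lifetime` helpers are hypothetical, the signature is not verified, and the sketch assumes integer top-level claims and that a spread equal to the maximum is allowed.

```bash
# Hypothetical helper: decode the payload (second segment) of a JWT.
# It does not verify the signature.
jwt_payload() {
  # Convert base64url to standard base64.
  seg=$(printf '%s' "$1" | cut -d. -f2 | tr '_-' '/+')
  # Restore the padding that JWT encoding omits.
  case $(( ${#seg} % 4 )) in
    2) seg="${seg}==" ;;
    3) seg="${seg}=" ;;
  esac
  printf '%s' "$seg" | base64 -d
}

# Hypothetical helper: check_lifetime TOKEN [MAX_SECONDS], default 3600.
check_lifetime() {
  payload=$(jwt_payload "$1")
  max=${2:-3600}
  # Assumes iat and exp are integers and appear only at the top level.
  iat=$(printf '%s\n' "$payload" | sed -n 's/.*"iat" *: *\([0-9][0-9]*\).*/\1/p')
  exp=$(printf '%s\n' "$payload" | sed -n 's/.*"exp" *: *\([0-9][0-9]*\).*/\1/p')
  if [ -z "$iat" ] || [ -z "$exp" ]; then
    echo "rejected: iat and exp are both required"
    return 1
  fi
  spread=$(( exp - iat ))
  # Assumption: a spread equal to the maximum is accepted.
  if [ "$spread" -gt "$max" ]; then
    echo "rejected: ${spread}s exceeds ${max}s"
    return 1
  fi
  echo "ok: ${spread}s within ${max}s"
}
```

For example, a token issued for two hours has a spread of 7200 seconds, so it exceeds the default of 3600 and needs a larger limit.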

## Returns

- `BetaFederationIssuer object`

  Registered external OIDC identity provider.

  Records an external IdP the organization trusts for the RFC 7523
  jwt-bearer grant. The `issuer_url` must match the JWT `iss` claim exactly.

  - `type: "federation_issuer"`

    default: federation_issuer

  - `id: string`

    Tagged ID of the federation issuer.

  - `archived_at: string or null`

    When this issuer was archived. If set, all rules referencing this issuer reject token exchange.

    format: date-time

  - `archived_by_actor_id: string or null`

    Tagged ID (`user_`/`svac_`) of the actor that archived this issuer.

  - `check_jti: boolean`

    Whether the jwt-bearer exchange enforces JTI single-use (replay protection) for tokens from this issuer. Applies only to assertions carrying a `jti` claim; tokens without one are accepted without single-use enforcement.

  - `created_at: string`

    When this issuer was created.

    format: date-time

  - `created_by_actor_id: string or null`

    Tagged ID (`user_`/`svac_`) of the actor that created this issuer.

  - `issuer_url: string`

    The `iss` claim value. Incoming JWTs must match exactly.

  - `jwks: BetaJWKSDiscovery or BetaJWKSExplicitURL or BetaJWKSInline`

    How signing keys are obtained for signature verification.

    - `BetaJWKSDiscovery object`

      JWKS via the issuer's OIDC discovery document.

      - `type: "discovery"`

      - `ca_cert_pem: optional string or null`

        Optional custom CA (PEM) for TLS verification of the JWKS fetch.

        maxLength: 8192

      - `discovery_base: optional string or null`

        Base URL used for OIDC discovery. Set when the discovery URL differs from `issuer_url`.

    - `BetaJWKSExplicitURL object`

      JWKS fetched from a fixed endpoint.

      - `type: "explicit_url"`

      - `url: string`

        JWKS endpoint.

        minLength: 1

      - `ca_cert_pem: optional string or null`

        Optional custom CA (PEM) for TLS verification of the JWKS fetch.

        maxLength: 8192

    - `BetaJWKSInline object`

      JWKS supplied directly; no network fetch.

      - `type: "inline"`

      - `keys: array of map[unknown]`

        Inline JWK objects.

        minItems: 1

  - `jwks_polling_disabled_at: string or null`

    If set, Anthropic's JWKS poller has paused polling for this issuer after repeated fetch failures. Once the upstream JWKS endpoint is fixed, re-enable polling by sending `jwks_polling_disabled: false` in a POST request to the issuer update endpoint. You may need a Console session for this if the issuer backs a rule with any scope other than `workspace:developer` or `workspace:inference`. See [Permissions and constraints](https://platform.claude.com/docs/en/manage-claude/wif-admin-api?sdk=http#permissions-and-constraints).

    format: date-time

  - `max_jwt_lifetime_seconds: number`

    Maximum allowed iat→exp spread for assertions from this issuer (1-176400 seconds, i.e. up to 49h). Assertions must carry both `iat` and `exp`; a missing `iat` is rejected.

  - `name: string`

    Admin-chosen slug identifier.

  - `poll_status: BetaFederationIssuerPollStatus or null`

    Live state of Anthropic's JWKS polling for this issuer. Populated on both single-issuer retrieval and list responses, including archived issuers. Typically null for inline-key issuers (no polling), or when poll status is temporarily unavailable or polling has not started yet.

    - `consecutive_failures: number`

      Consecutive fetch failures since the last success.

    - `last_fetched_at: string or null`

      When the last successful fetch completed.

      format: date-time

    - `next_poll_at: string or null`

      When the next fetch is scheduled. Null if paused.

      format: date-time

  - `updated_at: string`

    When this issuer was last updated.

    format: date-time

  - `updated_by_actor_id: string or null`

    Tagged ID (`user_`/`svac_`) of the actor that last updated this issuer.
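The status fields above can be combined into a rough health summary. This is a sketch under stated assumptions: the `is_null` and `issuer_state` helpers, the state labels, and the order of checks are hypothetical, and the pattern matching assumes each key and its value share a line. A JSON tool such as `jq` would be more robust.

```bash
# Hypothetical helper: succeed if KEY is null in the JSON text.
is_null() {
  printf '%s\n' "$2" | grep -Eq "\"$1\"[[:space:]]*:[[:space:]]*null"
}

# Hypothetical helper: read an issuer object on stdin and print a label.
# The labels are illustrative and are not API values.
issuer_state() {
  json=$(cat)
  if ! is_null archived_at "$json"; then
    echo "archived"        # rules referencing the issuer reject token exchange
  elif ! is_null jwks_polling_disabled_at "$json"; then
    echo "polling-paused"  # fix the JWKS endpoint, then re-enable polling
  elif is_null poll_status "$json"; then
    echo "no-poll-status"  # inline keys, not polled yet, or status unavailable
  else
    failures=$(printf '%s\n' "$json" |
      sed -n 's/.*"consecutive_failures" *: *\([0-9][0-9]*\).*/\1/p')
    if [ "${failures:-0}" -gt 0 ]; then
      echo "fetch-failing"
    else
      echo "polling-ok"
    fi
  fi
}
```

Archival is checked first because `poll_status` can still be populated for archived issuers.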

## Errors

Any method can also return the general [HTTP errors](https://platform.claude.com/docs/en/api/errors?sdk=http).

Each code below is the value of `error.details.error_code` in the response body.

- `sandbox_egress_restricted` (HTTP status 403)

  The request came from a Claude sandbox with restricted network access, and such sandboxes are not allowed to call this endpoint. Send the request from outside the sandbox, or from a sandbox with unrestricted network access.
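A minimal sketch of branching on the HTTP status and `error.details.error_code`, covering the 403 above and the 409 returned for a duplicate name. The `explain_failure` helper and its messages are hypothetical, and the sample body is trimmed to the one documented path rather than being a full error response.

```bash
# Hypothetical helper: explain_failure HTTP_STATUS RESPONSE_BODY
explain_failure() {
  http_status=$1
  # Assumes error_code appears once, as a string, on a single line.
  code=$(printf '%s\n' "$2" | sed -n 's/.*"error_code" *: *"\([^"]*\)".*/\1/p')
  case "${http_status}:${code}" in
    403:sandbox_egress_restricted)
      echo "retry outside the restricted sandbox" ;;
    409:*)
      echo "choose a different issuer name" ;;
    *)
      echo "see the general HTTP errors (status ${http_status})" ;;
  esac
}

# Trimmed sample body, not a complete API response.
explain_failure 403 '{"error":{"details":{"error_code":"sandbox_egress_restricted"}}}'
```

With curl, `-o response.json -w '%{http_code}'` saves the body to a file and prints the status code, which supplies both arguments.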

## Example

```bash
curl https://api.anthropic.com/v1/organizations/federation_issuers \
    -H 'Content-Type: application/json' \
    -H 'anthropic-version: 2026-10-21' \
    -H "Authorization: Bearer $ANTHROPIC_API_KEY" \
    -d '{
          "issuer_url": "https://token.actions.githubusercontent.com",
          "name": "github-actions"
        }'
```
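A sketch of the same request with the optional fields set, using `explicit_url` and a custom CA whose line breaks must be escaped to fit in a JSON string. The `create_issuer_with_ca` helper, the `internal-idp` name, the `example` hostnames, and the 900-second limit are all assumptions.

```bash
# Hypothetical helper: create_issuer_with_ca PATH_TO_CA_PEM
create_issuer_with_ca() {
  # ca_cert_pem is limited to 8192 characters; PEM is ASCII, so count bytes.
  if [ $(( $(wc -c < "$1") )) -gt 8192 ]; then
    echo "CA PEM exceeds 8192 characters" >&2
    return 1
  fi

  # Drop carriage returns and replace each line break with a literal \n.
  ca=$(awk '{ sub(/\r$/, ""); printf "%s\\n", $0 }' "$1")

  # Name, hosts, and lifetime are placeholder values.
  body=$(printf '{
    "issuer_url": "https://idp.internal.example",
    "name": "internal-idp",
    "check_jti": true,
    "max_jwt_lifetime_seconds": 900,
    "jwks": {
      "type": "explicit_url",
      "url": "https://keys.example.com/jwks.json",
      "ca_cert_pem": "%s"
    }
  }' "$ca")

  # The bearer credential must be an OAuth access token with the org:admin scope.
  curl https://api.anthropic.com/v1/organizations/federation_issuers \
      -H 'Content-Type: application/json' \
      -H 'anthropic-version: 2026-10-21' \
      -H "Authorization: Bearer $ANTHROPIC_API_KEY" \
      -d "$body"
}
```

Call it with the path to the CA certificate, for example `create_issuer_with_ca ./ca.pem`.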

### Response (200)

```json
{
  "id": "fdis_01SDCCSbTxrXDpWc1phhtcfK",
  "archived_at": "2019-12-27T18:11:19.117Z",
  "archived_by_actor_id": "archived_by_actor_id",
  "check_jti": true,
  "created_at": "2024-10-30T23:58:27.427722Z",
  "created_by_actor_id": "created_by_actor_id",
  "issuer_url": "https://token.actions.githubusercontent.com",
  "jwks": {
    "type": "discovery",
    "ca_cert_pem": "ca_cert_pem",
    "discovery_base": "discovery_base"
  },
  "jwks_polling_disabled_at": "2019-12-27T18:11:19.117Z",
  "max_jwt_lifetime_seconds": 0,
  "name": "github-actions",
  "poll_status": {
    "consecutive_failures": 0,
    "last_fetched_at": "2019-12-27T18:11:19.117Z",
    "next_poll_at": "2019-12-27T18:11:19.117Z"
  },
  "type": "federation_issuer",
  "updated_at": "2024-10-30T23:58:27.427722Z",
  "updated_by_actor_id": "updated_by_actor_id"
}
```