---
title: Create Federation Rule
url: https://platform.claude.com/docs/en/api/beta/organization/federation/rules/create
---

# Create Federation Rule

**POST** `/v1/organizations/federation_rules`

**Requires an OAuth access token with the `org:admin` scope**, obtained from `ant auth login --scope org:admin` or through a workload identity federation (WIF) rule. Admin API keys are not accepted. See [Manage WIF with the Admin API](https://platform.claude.com/docs/en/manage-claude/wif-admin-api?sdk=http).

Create a federation rule owned by your organization.

The referenced issuer and the target service account must already exist
in the same organization; invalid references are rejected with a 400
error. The workspace reference is also validated.

Workspace membership is checked at token exchange, not at rule creation.
Each exchange resolves a single enabled workspace and is rejected unless
the target service account is a member of that workspace (it is
implicitly a member of the default workspace). Rules carrying only the
legacy `workspace_id` binding do not enforce this check.

Rules on well-known shared issuers (GitHub Actions, GitLab, Buildkite,
Terraform Cloud, Google) must constrain tenant identity in one of these
ways:

- an identity-bearing claim
- a tenant-pinning subject prefix (such as `repo:YOUR_ORG/...`)
- a CEL condition referencing one of those identity claims (e.g.
  `claims.repository_owner`)

With an OAuth token, you can manage rules whose `oauth_scope` is
`workspace:developer` or `workspace:inference`. For other scopes, you may
need a Console session. See [Permissions and
constraints](https://platform.claude.com/docs/en/manage-claude/wif-admin-api?sdk=http#permissions-and-constraints).
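
The three ways to constrain tenant identity can be sketched as alternative `match` objects for a GitHub Actions issuer. This is a minimal sketch: `my-org` is a placeholder, the variable names are hypothetical, and it assumes `repo:my-org/*` counts as a tenant-pinning prefix.

```bash
# Placeholder organization name; it is not JSON-escaped, so keep it a plain slug.
org='my-org'

# 1. Exact match on an identity-bearing claim.
match_by_claim=$(printf '{"claims": {"repository_owner": "%s"}}' "$org")

# 2. Subject prefix. The trailing * makes it a prefix match.
#    Assumption: an org-level prefix is accepted as tenant-pinning.
match_by_subject=$(printf '{"subject_prefix": "repo:%s/*"}' "$org")

# 3. CEL condition. The inner quotes are escaped so the result is valid JSON.
match_by_condition=$(printf '{"condition": "claims.repository_owner == \\"%s\\""}' "$org")

printf '%s\n' "$match_by_claim" "$match_by_subject" "$match_by_condition"
```

A shared issuer signs tokens for many unrelated tenants, so a rule without one of these constraints could match another organization's workloads.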

## Headers

- `"anthropic-version": optional string`

  The version of the Claude API you want to use.

  Read more about [versioning and our version history](https://platform.claude.com/docs/en/api/versioning?sdk=http).

- `"anthropic-beta": optional array of AnthropicBeta`

  Optional header to specify the beta version(s) you want to use.

  - `string`

  - `"computer-use-2024-10-22"`

  - `"computer-use-2025-01-24"`

  - `"output-128k-2025-02-19"`

  - `"mcp-client-2025-04-04"`

  - `"mcp-client-2025-11-20"`

  - `"dev-full-thinking-2025-05-14"`

  - `"interleaved-thinking-2025-05-14"`

  - `"code-execution-2025-05-22"`

  - `"context-1m-2025-08-07"`

  - `"context-management-2025-06-27"`

  - `"model-context-window-exceeded-2025-08-26"`

  - `"fast-mode-2026-02-01"`

  - `"output-300k-2026-03-24"`

  - `"user-profiles-2026-03-24"`

  - `"user-profiles-2026-08-18"`

  - `"user-profiles-2026-09-04"`

  - `"advisor-tool-2026-03-01"`

  - `"managed-agents-2026-04-01"`

  - `"dreaming-2026-04-21"`

  - `"thinking-token-count-2026-05-13"`

  - `"server-side-fallback-2026-06-01"`

  - `"server-side-fallback-2026-07-01"`

  - `"fallback-credit-2026-06-01"`

  - `"fallback-credit-2026-07-01"`

  - `"agent-memory-2026-07-22"`

  - `"mid-conversation-tool-changes-2026-07-01"`

  - `"compact-2026-01-12"`

  - `"computer-use-2025-11-24"`

  - `"mcp-tunnels-2026-06-22"`

  - `"structured-outputs-2025-11-13"`

  - `"task-budgets-2026-03-13"`

  - `"thinking-display-updates-2026-08-18"`

  - `"mid-conversation-output-config-2026-07-01"`

  - `"thinking-binding-controls-2026-08-01"`

  - `"mid-conversation-system-clear-at-2026-08-21"`

  - `"compact-2026-09-04"`

  - `"inline-tools-2026-09-15"`

  - `"mcp-client-2026-09-15"`

  - `"ce-plugins-2026-09-01"`

  - `"spend-limit-reads-2026-09-26"`

  - `"telemetry-destinations-2026-08-11"`

  - `"webhooks-2026-10-07"`

  - `"admin-user-sign-out-2026-10-08"`

  - `"message-threads-2026-08-12"`

  - `"analytics-usage-cost-2026-08-24"`

  - `"experimental-claude-tag-2026-10-21"`

  - `"admin-ip-allowlist-2026-10-22"`

  - `"ce-claude-code-managed-settings-2026-10-06"`

  - `"ce-connectors-2026-09-16"`

  - `"ce-project-tags-2026-10-09"`

  - `"efs-2026-10-01"`

  - `"google-managed-data-controls-2026-09-01"`

  - `"mcp-client-2026-11-21"`

  - `"platform-efs-attestation-2026-11-05"`

  - `"resumption-2026-10-08"`

  - `"thinking-display-titles-2026-12-01"`

  - `"user-profiles-billing-2026-10-01"`

## Body parameters

- `issuer_id: string`

  Tagged ID of the federation issuer.

- `match: BetaFederationRuleMatch`

  Conditions the verified JWT must satisfy for this rule to apply. All populated matcher fields must pass. At least one of `subject_prefix` (other than a wildcard-only value like `*`), `claims`, or `condition` is required. Neither `audience` alone nor an `iss` entry in `claims` that equals the issuer's own `issuer_url` is sufficient.

  - `audience: optional string or null`

    Exact match against the `aud` claim (any element if array). When omitted, the JWT's `aud` must still equal Anthropic's expected audience for the issuer; setting this field overrides that default.

    maxLength: 1024

  - `claims: optional map[string] or null`

    Exact-match `{claim: value}` pairs against top-level claims. Only string-valued claims can be matched; use `condition` for non-string claims.

  - `condition: optional string or null`

    CEL expression over claims for logic the structural fields can't express. Must evaluate to a boolean and may reference only the `claims` variable; a constant-true expression (such as `true`) is rejected with 400.

    maxLength: 4096

  - `subject_prefix: optional string or null`

    Match the verified JWT `sub` claim. Exact match unless the value ends with `*`, in which case it is a prefix match. Example: `repo:my-org/my-repo:ref:refs/heads/main`.

    maxLength: 1024

- `name: string`

  Slug identifier (lowercase, digits, hyphens). Unique within the organization; a duplicate name returns 409.

  minLength: 1, maxLength: 255

- `oauth_scope: string`

  Space-separated OAuth scopes. With an OAuth token, you can set `workspace:developer` or `workspace:inference`. To set other scopes, such as `org:admin`, you may need a Console session. See [Permissions and constraints](https://platform.claude.com/docs/en/manage-claude/wif-admin-api?sdk=http#permissions-and-constraints).

  minLength: 1

- `target: BetaServiceAccountTarget`

  Identity that tokens minted via this rule act as. Currently always a `service_account` target.

  - `type: "service_account"`

  - `service_account_id: string`

    Tagged ID of the service account to mint tokens for.

  - `service_account_name: optional string or null`

    Service account's display name at read time. Ignored on writes.

- `applies_to_all_workspaces: optional boolean`

  When true, enable this rule for every workspace in the org (including workspaces created later).

- `attributes: optional map[string] or null`

  CEL expressions `{name: expr}` extracting named values from claims. Not yet supported; any non-empty value is rejected with 400.

- `description: optional string or null`

  Optional free-text description.

  maxLength: 2000

- `token_lifetime_seconds: optional number`

  Lifetime in seconds for access tokens minted via this rule (60-86400). Defaults to 3600 (1h). Minted tokens are capped at `max(60, min(this value, 2 × remaining assertion validity))` seconds.

  minimum: 60, maximum: 86400

- `workspace_id: optional string or null`

  Tagged ID of the workspace to enable this rule for. Required unless `applies_to_all_workspaces` is true. Additional workspaces can be added via the `/federation_rules/{federation_rule_id}/workspaces` sub-resource.
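
The `subject_prefix` matching rule and the `token_lifetime_seconds` cap can be reproduced locally to predict how a rule behaves. This is a sketch of the documented behavior, not the server's implementation. The function names are hypothetical, and it assumes "remaining assertion validity" means the whole seconds left until the JWT expires.

```bash
# Hypothetical helper: succeeds if the JWT `sub` ($2) satisfies subject_prefix ($1).
subject_matches() {
  case $1 in
    *'*')
      # Trailing *: drop it and compare the remainder as a literal prefix.
      prefix=${1%?}
      case $2 in
        "$prefix"*) return 0 ;;
        *) return 1 ;;
      esac
      ;;
    *) [ "$1" = "$2" ] ;; # No trailing *: exact match.
  esac
}

# Hypothetical helper: prints max(60, min($1, 2 * $2)), where $1 is
# token_lifetime_seconds and $2 is assumed to be seconds until the JWT expires.
minted_lifetime_cap() {
  cap=$((2 * $2))
  if [ "$1" -lt "$cap" ]; then cap=$1; fi
  if [ "$cap" -lt 60 ]; then cap=60; fi
  echo "$cap"
}

if subject_matches 'repo:my-org/*' 'repo:my-org/my-repo:ref:refs/heads/main'; then
  echo 'match' # prints "match"
fi
minted_lifetime_cap 3600 300  # prints 600
minted_lifetime_cap 3600 10   # prints 60
minted_lifetime_cap 3600 7200 # prints 3600
```

Raising `token_lifetime_seconds` therefore has no effect once it exceeds twice the assertion's remaining validity.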

## Returns

- `BetaFederationRule object`

  Authorization rule binding an external OIDC identity to Anthropic.

  At token exchange, the rule's match conditions are evaluated and an OAuth
  access token is minted for the resolved target. The token is scoped to a
  single workspace where the rule is enabled; when the rule is enabled for
  more than one, the caller chooses the workspace at exchange time.

  For rules enabled via `workspace_ids` or `applies_to_all_workspaces`, the
  target service account must be a member of that workspace (it is
  implicitly a member of the default workspace). Rules carrying only the
  legacy `workspace_id` binding do not enforce this membership check.

  - `type: "federation_rule"`

    default: federation_rule

  - `id: string`

    Tagged ID of the federation rule.

  - `applies_to_all_workspaces: boolean`

    When true, this rule is enabled for every workspace in the org (including ones created after the rule). `workspace_ids` is ignored at exchange time.

  - `archived_at: string or null`

    If set, this rule is archived and rejects token exchange.

    format: date-time

  - `archived_by_actor_id: string or null`

    Tagged ID (`user_`/`svac_`) of the actor that archived this rule.

  - `attributes: map[string] or null`

    CEL expressions extracting named values from claims. Not yet supported; always null.

  - `created_at: string`

    When this rule was created.

    format: date-time

  - `created_by_actor_id: string or null`

    Tagged ID (`user_`/`svac_`) of the actor that created this rule.

  - `description: string or null`

    Optional free-text description.

  - `issuer_id: string`

    Tagged ID of the issuer whose tokens this rule accepts.

  - `issuer_name: string or null`

    Issuer's display name at read time.

  - `match: BetaFederationRuleMatch`

    Conditions the verified JWT must satisfy for this rule to apply. All populated matcher fields must pass.

    - `audience: optional string or null`

      Exact match against the `aud` claim (any element if array). When omitted, the JWT's `aud` must still equal Anthropic's expected audience for the issuer; setting this field overrides that default.

      maxLength: 1024

    - `claims: optional map[string] or null`

      Exact-match `{claim: value}` pairs against top-level claims. Only string-valued claims can be matched; use `condition` for non-string claims.

    - `condition: optional string or null`

      CEL expression over claims for logic the structural fields can't express. Must evaluate to a boolean and may reference only the `claims` variable; a constant-true expression (such as `true`) is rejected with 400.

      maxLength: 4096

    - `subject_prefix: optional string or null`

      Match the verified JWT `sub` claim. Exact match unless the value ends with `*`, in which case it is a prefix match. Example: `repo:my-org/my-repo:ref:refs/heads/main`.

      maxLength: 1024

  - `name: string`

    Admin-chosen slug identifier.

  - `oauth_scope: string`

    Space-separated OAuth scopes granted on the minted token.

  - `target: BetaServiceAccountTarget`

    What this rule targets. Check `type` before reading the other fields. Tokens minted via a rule whose target `type` is `service_account` act as that service account.

    - `type: "service_account"`

    - `service_account_id: string`

      Tagged ID of the service account to mint tokens for.

    - `service_account_name: optional string or null`

      Service account's display name at read time. Ignored on writes.

  - `token_lifetime_seconds: number`

    Lifetime in seconds of access tokens minted via this rule. Minted tokens are capped at `max(60, min(this value, 2 × remaining assertion validity))` seconds.

  - `updated_at: string`

    When this rule was last updated.

    format: date-time

  - `updated_by_actor_id: string or null`

    Tagged ID (`user_`/`svac_`) of the actor that last updated this rule.

  - `workspace_id: string or null`

    Legacy single-workspace binding. Prefer `workspace_ids` and the `/federation_rules/{federation_rule_id}/workspaces` sub-resource for managing workspace enablement.

  - `workspace_ids: array of string`

    Tagged IDs of the workspaces this rule is enabled for. May be empty for older rules that only carry the legacy `workspace_id` binding. Ignored at exchange time when `applies_to_all_workspaces` is true (the list may still be non-empty).
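
The interaction between `archived_at`, `applies_to_all_workspaces`, `workspace_ids`, and the legacy `workspace_id` can be sketched as a single decision. The function name, its output labels, and the workspace IDs are hypothetical, and the sketch does not cover a rule whose legacy `workspace_id` names a workspace missing from a non-empty `workspace_ids`.

```bash
# Hypothetical helper. Arguments: requested workspace, archived_at,
# applies_to_all_workspaces, legacy workspace_id, then each workspace_ids entry.
# JSON null is passed as the literal word "null".
exchange_binding() {
  workspace=$1
  archived_at=$2
  applies_to_all=$3
  legacy_id=$4
  shift 4 # The remaining arguments are workspace_ids.

  # Archived rules reject token exchange.
  if [ "$archived_at" != null ]; then echo rejected; return; fi

  # workspace_ids is ignored when the rule covers every workspace.
  if [ "$applies_to_all" = true ]; then echo membership-required; return; fi

  for id in "$@"; do
    if [ "$id" = "$workspace" ]; then echo membership-required; return; fi
  done

  # Rules carrying only the legacy workspace_id binding do not enforce membership.
  if [ "$#" -eq 0 ] && [ "$legacy_id" = "$workspace" ]; then
    echo no-membership-check
    return
  fi

  echo rejected
}

exchange_binding wrkspc_a null false null wrkspc_a wrkspc_b # prints membership-required
exchange_binding wrkspc_a null false wrkspc_a               # prints no-membership-check
exchange_binding wrkspc_c null false null wrkspc_a          # prints rejected
```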

## Errors

Any method can also return the general [HTTP errors](https://platform.claude.com/docs/en/api/errors?sdk=http).

Each code below is the value of `error.details.error_code` in the response body.

- `sandbox_egress_restricted` (HTTP status 403)

  The request came from a Claude sandbox with restricted network access, which is not allowed to make this request. Send it from outside the sandbox, or from a sandbox with unrestricted network access.
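
A caller can branch on the HTTP status together with `error.details.error_code`. This minimal sketch covers only the 400, 403, and 409 cases described on this page; the function name and messages are hypothetical.

```bash
# Hypothetical helper: $1 is the HTTP status, $2 is error.details.error_code
# (empty when the response has none).
explain_failure() {
  case "$1:$2" in
    403:sandbox_egress_restricted)
      echo 'retry from outside the restricted sandbox' ;;
    409:*)
      echo 'rule name already in use' ;;
    400:*)
      echo 'check the references, match conditions, and attributes' ;;
    *)
      echo 'see the general HTTP errors' ;;
  esac
}

explain_failure 403 sandbox_egress_restricted # prints "retry from outside the restricted sandbox"
explain_failure 409 ''                        # prints "rule name already in use"
```

If `jq` is available, `jq -r '.error.details.error_code // empty'` reads the code from a response body on standard input, and curl's `-w '%{http_code}'` option reports the status.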

## Example

```bash
curl https://api.anthropic.com/v1/organizations/federation_rules \
    -H 'Content-Type: application/json' \
    -H 'anthropic-version: 2026-10-21' \
    -H "Authorization: Bearer $ANTHROPIC_API_KEY" \
    -d '{
          "issuer_id": "fdis_01SDCCSbTxrXDpWc1phhtcfK",
          "match": {
            "claims": {
              "event_name": "push",
              "ref": "refs/heads/main",
              "repository_id": "123456789",
              "repository_owner_id": "987654321"
            }
          },
          "name": "prod-deploy-pipeline",
          "oauth_scope": "workspace:developer",
          "target": {
            "service_account_id": "svac_01SDCCSbTxrXDpWc1phhtcfK",
            "type": "service_account"
          },
          "workspace_id": "wrkspc_01AbCdEfGhJkLmNpQrStUvWx"
        }'
```

### Response (200)

```json
{
  "id": "fdrl_01SDCCSbTxrXDpWc1phhtcfK",
  "applies_to_all_workspaces": true,
  "archived_at": "2019-12-27T18:11:19.117Z",
  "archived_by_actor_id": "archived_by_actor_id",
  "attributes": {
    "foo": "string"
  },
  "created_at": "2024-10-30T23:58:27.427722Z",
  "created_by_actor_id": "created_by_actor_id",
  "description": "description",
  "issuer_id": "issuer_id",
  "issuer_name": "issuer_name",
  "match": {
    "audience": "audience",
    "claims": {
      "foo": "string"
    },
    "condition": "condition",
    "subject_prefix": "subject_prefix"
  },
  "name": "prod-deploy-pipeline",
  "oauth_scope": "oauth_scope",
  "target": {
    "service_account_id": "svac_01SDCCSbTxrXDpWc1phhtcfK",
    "type": "service_account",
    "service_account_name": "service_account_name"
  },
  "token_lifetime_seconds": 0,
  "type": "federation_rule",
  "updated_at": "2024-10-30T23:58:27.427722Z",
  "updated_by_actor_id": "updated_by_actor_id",
  "workspace_id": "workspace_id",
  "workspace_ids": [
    "string"
  ]
}
```
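
As a variation on the example request, a rule can cover every workspace, which makes `workspace_id` unnecessary. This is a sketch under stated assumptions: the issuer and service account IDs are reused from the example, while the rule name, the repository, the `create_rule` function, and the `ANTHROPIC_OAUTH_TOKEN` variable (an `org:admin` OAuth access token) are hypothetical.

```bash
# Request body: org-wide rule, exact subject match, 15-minute tokens.
# The name and repository are placeholders.
body=$(cat <<'EOF'
{
  "issuer_id": "fdis_01SDCCSbTxrXDpWc1phhtcfK",
  "match": {
    "subject_prefix": "repo:my-org/my-repo:ref:refs/heads/main"
  },
  "name": "org-wide-inference",
  "oauth_scope": "workspace:inference",
  "target": {
    "service_account_id": "svac_01SDCCSbTxrXDpWc1phhtcfK",
    "type": "service_account"
  },
  "applies_to_all_workspaces": true,
  "token_lifetime_seconds": 900
}
EOF
)

# Hypothetical wrapper: sends its first argument as the request body.
create_rule() {
  curl https://api.anthropic.com/v1/organizations/federation_rules \
      -H 'Content-Type: application/json' \
      -H 'anthropic-version: 2026-10-21' \
      -H "Authorization: Bearer $ANTHROPIC_OAUTH_TOKEN" \
      -d "$1"
}

# Print the body for review; nothing is sent until create_rule is called.
printf '%s\n' "$body"
```

Run `create_rule "$body"` to send the request. Token exchange still requires the service account to be a member of whichever workspace the caller selects.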