---
title: Create Invite
url: https://platform.claude.com/docs/en/api/beta/organization/invites/create
---

# Create Invite

**POST** `/v1/organizations/invites`

Invite a user to join the organization by email.

On plans that draw members from a finite pool of purchased seats, the invite automatically consumes a seat from the lowest tier that has one available; there is no seat-tier parameter. When no seat is free, the request fails with a 400 error instead of purchasing a seat.
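
Because a full seat pool is reported as an HTTP error, a caller may want to branch on the status code instead of assuming the invite was created. A minimal sketch, assuming a hypothetical `create_invite` wrapper and an `ANTHROPIC_API_KEY` that is allowed to create invites; the URL and headers are the ones from this page's example request.

```bash
# Hypothetical wrapper (not part of the API).
# Usage: create_invite JSON_BODY
# Prints the response body on HTTP 200; otherwise reports the failure and returns 1.
create_invite() {
  # -w appends the HTTP status code on its own line after the response body.
  response=$(curl -sS -w '\n%{http_code}' https://api.anthropic.com/v1/organizations/invites \
      -H 'Content-Type: application/json' \
      -H 'anthropic-version: 2026-10-21' \
      -H "Authorization: Bearer $ANTHROPIC_API_KEY" \
      -d "$1") || return 1

  http_status=$(printf '%s\n' "$response" | tail -n 1)  # last line: status code
  body=$(printf '%s\n' "$response" | sed '$d')          # all earlier lines: body

  if [ "$http_status" = 200 ]; then
    printf '%s\n' "$body"
  else
    printf 'invite not created (HTTP %s): %s\n' "$http_status" "$body" >&2
    return 1
  fi
}
```

Call it as `create_invite '{"email": "user@example.com", "role": "user"}'`. A 400 has several possible causes besides seat availability, so the sketch prints the full error body rather than guessing the reason.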

## Headers

- `"anthropic-version": optional string`

  The version of the Claude API you want to use.

  Read more about [versioning and our version history](https://platform.claude.com/docs/en/api/versioning?sdk=http).

## Body parameters

- `email: string`

  Email address of the User to invite.

  format: email

- `role: "billing" or "claude_code_user" or "developer" or 2 more`

  Role for the invited User.

  The accepted values depend on the organization type. Console and API organizations accept `user`, `developer`, `billing`, and `claude_code_user`; `admin` cannot be assigned through the API. Claude Enterprise organizations accept `user` and `managed`; inviting with the `managed` role requires the `write:rbac_groups` scope in addition to `write:members`.

  - `"billing"`

  - `"claude_code_user"`

  - `"developer"`

  - `"managed"`

  - `"user"`

- `rbac_group_ids: optional array of string`

  RBAC group IDs to assign to the User when the Invite is accepted. A non-empty array is accepted only for a Claude Enterprise organization with RBAC groups, and requires the key to carry the `write:rbac_groups` scope.

  maxItems: 100
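
The rules above for `role` and `rbac_group_ids` can be sketched as a client-side pre-check. The `check_invite` helper and the `console` and `enterprise` labels are hypothetical names introduced for illustration (`console` stands for Console and API organizations). The sketch assumes an `enterprise` organization has RBAC groups; the API remains the authority on what is accepted.

```bash
# Hypothetical pre-check (not part of the API).
# Usage: check_invite ORG_TYPE ROLE GROUP_COUNT
# ORG_TYPE is "console" or "enterprise", labels invented for this sketch.
check_invite() {
  org_type=$1
  role=$2
  group_count=$3

  # Accepted roles depend on the organization type; `admin` matches neither list.
  case "$org_type:$role" in
    console:user | console:developer | console:billing | console:claude_code_user) ;;
    enterprise:user | enterprise:managed) ;;
    *)
      echo "role '$role' is not accepted for $org_type organizations" >&2
      return 1
      ;;
  esac

  # rbac_group_ids holds at most 100 items.
  if [ "$group_count" -gt 100 ]; then
    echo "rbac_group_ids accepts at most 100 items" >&2
    return 1
  fi

  # A non-empty rbac_group_ids array is limited to Claude Enterprise organizations.
  if [ "$group_count" -gt 0 ] && [ "$org_type" != enterprise ]; then
    echo "rbac_group_ids requires a Claude Enterprise organization" >&2
    return 1
  fi

  # The managed role and group assignment both need the extra scope.
  if [ "$role" = managed ] || [ "$group_count" -gt 0 ]; then
    echo "ok, needs write:rbac_groups"
  else
    echo "ok"
  fi
}

check_invite console developer 0   # prints "ok"
check_invite enterprise managed 0  # prints "ok, needs write:rbac_groups"
```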

## Returns

- `BetaOrganizationInvite object`

  - `type: "invite"`

    Object type.

    For Invites, this is always `"invite"`.

    default: invite

  - `id: string`

    ID of the Invite.

  - `accepted_at: string or null`

    RFC 3339 datetime string indicating when the Invite was accepted, or null if it has not been accepted.

    format: date-time

  - `created_by: BetaOrganizationInviteActor or null`

    Who sent the Invite: a User, a service account, an Admin API key, an API key, or Anthropic. Null if the sender isn't recorded.

    - `BetaOrganizationInviteUserActor object`

      - `type: "user_actor"`

        Actor type. Always `"user_actor"` for a User.

        default: user_actor

      - `user_id: string`

        ID of the User who sent the Invite.

    - `BetaOrganizationInviteServiceAccountActor object`

      - `type: "service_account_actor"`

        Actor type. Always `"service_account_actor"` for a service account.

        default: service_account_actor

      - `service_account_id: string`

        ID of the service account that sent the Invite.

    - `BetaOrganizationInviteAdminAPIKeyActor object`

      - `type: "admin_api_key_actor"`

        Actor type. Always `"admin_api_key_actor"` for an Admin API key.

        default: admin_api_key_actor

      - `admin_api_key_id: string`

        ID of the Admin API key that sent the Invite.

    - `BetaOrganizationInviteAPIActor object`

      - `type: "api_actor"`

        Actor type. Always `"api_actor"` for an API key.

        default: api_actor

      - `api_key_id: string`

        ID of the API key that sent the Invite.

    - `BetaOrganizationInviteAnthropicActor object`

      - `type: "anthropic_actor"`

        Actor type. Always `"anthropic_actor"` for Anthropic staff.

        default: anthropic_actor

      - `email_address: unknown or null`

        Always null. Anthropic staff aren't named.

  - `email: string`

    Email of the User being invited.

  - `expires_at: string`

    RFC 3339 datetime string indicating when the Invite expires.

    format: date-time

  - `invited_at: string`

    RFC 3339 datetime string indicating when the Invite was created.

    format: date-time

  - `rbac_group_ids: array of string`

    RBAC group IDs recorded on the Invite (Claude Enterprise organizations), to be assigned to the User when the Invite is accepted. `[]` when none.

  - `role: BetaOrganizationRole`

    Organization role of the User.

    - `"admin"`

    - `"billing"`

    - `"claude_code_user"`

    - `"developer"`

    - `"managed"`

    - `"membership_admin"`

    - `"owner"`

    - `"primary_owner"`

    - `"user"`

  - `status: "accepted" or "deleted" or "expired" or "pending"`

    Status of the Invite.

    - `"accepted"`

    - `"deleted"`

    - `"expired"`

    - `"pending"`
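
Each `created_by` variant stores the sender's ID under a different field name, so a client has to read `type` first. A minimal sketch of that lookup, using a hypothetical `sender_id_field` helper; the type values and field names come from the schema above.

```bash
# Hypothetical helper (not part of the API).
# Usage: sender_id_field ACTOR_TYPE
# Prints the created_by field that holds the sender's ID, or returns 1 if there is none.
sender_id_field() {
  case "$1" in
    user_actor)            echo user_id ;;
    service_account_actor) echo service_account_id ;;
    admin_api_key_actor)   echo admin_api_key_id ;;
    api_actor)             echo api_key_id ;;
    # anthropic_actor carries no ID, and an empty type stands for a null created_by.
    # Unrecognized types are also treated as having no known ID field.
    *)                     return 1 ;;
  esac
}

sender_id_field user_actor  # prints "user_id"
```

If `jq` is available, `jq -r '.created_by.type // empty'` extracts the type from a response and yields an empty string when `created_by` is null.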

## Errors

In addition to the codes listed here, any method can return the general [HTTP errors](https://platform.claude.com/docs/en/api/errors?sdk=http).

Each code below is the value of `error.details.error_code` in the response body.

- `already_member` (HTTP status 400)

  The email address already belongs to a user in the organization. The message names the user.

- `cannot_invite_emails_with_unverified_domains` (HTTP status 400)

  The email address's domain is not one of the verified domains of the organization's parent organization.

- `email_domain_not_allowed` (HTTP status 400)

  The organization restricts invites to an allowed list of email domains, and the list is empty or does not include the email address's domain.

- `invite_already_exists` (HTTP status 400)

  A pending invite already exists for the email address. The message names the invite.

- `org_member_limit_exceeded` (HTTP status 400)

  The organization has reached the member limit that Anthropic set for it. Pending invites count toward the limit.

- `rbac_group_grants_owner_access` (HTTP status 400)

  A role attached to an RBAC Group in the request grants owner access, so this API does not add members to that group (directly or through an invite), remove its members, or delete it. Make the change in the organization's admin settings in Claude.

- `rbac_group_owner_access_unconfirmed` (HTTP status 400)

  The API could not finish checking whether an RBAC Group in the request grants owner access, so it made no change. Retrying the same request will not help. Make the change in the organization's admin settings in Claude.

- `sandbox_egress_restricted` (HTTP status 403)

  The request came from a Claude sandbox with restricted network access, which is not allowed to make this request. Send it from outside the sandbox, or from a sandbox with unrestricted network access.
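
One way to act on these codes is to group them by the follow-up they call for. A sketch under stated assumptions: the `next_step` helper, its action labels, and the grouping are hypothetical choices for illustration, not part of the API.

```bash
# Hypothetical helper (not part of the API).
# Usage: next_step ERROR_CODE, where ERROR_CODE is error.details.error_code.
# Prints an illustrative action label; the labels are invented for this sketch.
next_step() {
  case "$1" in
    # The address is already a member or already has a pending invite.
    already_member | invite_already_exists)
      echo skip ;;
    # The address's domain is not verified or not on the allowed list.
    cannot_invite_emails_with_unverified_domains | email_domain_not_allowed)
      echo check-email-domain ;;
    # Pending invites count toward the member limit.
    org_member_limit_exceeded)
      echo review-member-limit ;;
    # These changes have to be made in the organization's admin settings in Claude.
    rbac_group_grants_owner_access | rbac_group_owner_access_unconfirmed)
      echo use-admin-settings ;;
    # Send from outside the sandbox, or from one with unrestricted network access.
    sandbox_egress_restricted)
      echo resend-without-network-restriction ;;
    # Anything else: fall back to general HTTP error handling.
    *)
      echo handle-as-general-error ;;
  esac
}

next_step invite_already_exists  # prints "skip"
```

If `jq` is available, `jq -r '.error.details.error_code'` extracts the code from an error response. Treating `already_member` and `invite_already_exists` as `skip` lets a bulk-invite script be rerun without stopping on addresses it has already handled.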

## Example

```bash
curl https://api.anthropic.com/v1/organizations/invites \
    -H 'Content-Type: application/json' \
    -H 'anthropic-version: 2026-10-21' \
    -H "Authorization: Bearer $ANTHROPIC_API_KEY" \
    -d '{
          "email": "user@example.com",
          "role": "user"
        }'
```

### Response (200)

```json
{
  "id": "invite_015gWxCN9Hfg2QhZwTK7Mdeu",
  "accepted_at": "2019-12-27T18:11:19.117Z",
  "created_by": {
    "type": "user_actor",
    "user_id": "user_01WxYzAbCdEfGhJkMnPqRsTu"
  },
  "email": "user@example.com",
  "expires_at": "2024-11-20T23:58:27.427722Z",
  "invited_at": "2024-10-30T23:58:27.427722Z",
  "rbac_group_ids": [
    "string"
  ],
  "role": "admin",
  "status": "pending",
  "type": "invite"
}
```
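
For a Claude Enterprise organization with RBAC groups, the same request can also set the `managed` role and assign a group. A minimal sketch, assuming a hypothetical `invite_managed_user` wrapper, a key with both `write:members` and `write:rbac_groups`, and arguments that contain no characters needing JSON escaping.

```bash
# Hypothetical wrapper (not part of the API).
# Usage: invite_managed_user EMAIL RBAC_GROUP_ID
# Assumes neither argument contains quotes, backslashes, or control characters,
# since printf does not JSON-escape its inputs.
invite_managed_user() {
  payload=$(printf '{"email": "%s", "role": "managed", "rbac_group_ids": ["%s"]}' "$1" "$2")

  curl https://api.anthropic.com/v1/organizations/invites \
      -H 'Content-Type: application/json' \
      -H 'anthropic-version: 2026-10-21' \
      -H "Authorization: Bearer $ANTHROPIC_API_KEY" \
      -d "$payload"
}
```

Call it as `invite_managed_user user@example.com "$RBAC_GROUP_ID"`, where `RBAC_GROUP_ID` is a placeholder variable holding one of your organization's group IDs. The group is recorded on the Invite and assigned to the User when the Invite is accepted.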