---
title: Create Organization Webhook Endpoint
url: https://platform.claude.com/docs/en/api/beta/organization/webhooks/create
---

# Create Organization Webhook Endpoint

**POST** `/v1/organizations/webhooks`

Create an organization webhook endpoint.

An organization webhook endpoint belongs to the organization rather than to one of its workspaces. An organization can have at most 32 organization webhook endpoints; both enabled and disabled endpoints count toward that limit.

The response includes the endpoint's signing secret. No read request returns the secret afterward, so store it as soon as you receive it.
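
A minimal sketch of capturing the secret straight from the create response, assuming the secret contains no quotes or escape sequences. The helper name `save_signing_secret` is hypothetical, and a local file stands in for whatever secret store you use.

```bash
# Hypothetical helper: read a create response on stdin and write its
# signing_secret to the file named by $1.
save_signing_secret() {
  # Assumption: the secret contains no double quotes or JSON escapes.
  secret=$(sed -n 's/.*"signing_secret"[[:space:]]*:[[:space:]]*"\([^"]*\)".*/\1/p')

  # Refuse to write anything that lacks the whsec_ prefix (e.g. an error body).
  case "$secret" in
    whsec_*) ;;
    *) echo 'no signing secret in response' >&2; return 1 ;;
  esac

  # umask 077 makes a newly created file readable and writable by its owner only.
  (umask 077 && printf '%s\n' "$secret" > "$1")
}
```

Piping the output of the create request into `save_signing_secret ./webhook-secret` keeps the secret out of terminal output.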

Every request must include the beta header `anthropic-beta: webhooks-2026-10-07`. A request without it returns `404`, exactly as if this API did not exist. Anthropic turns on organization webhook endpoints one organization at a time; until they are turned on for your organization, requests also return `404`.

Organization webhook endpoints are in beta and are not available to organizations with HIPAA readiness enabled.
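
Because a missing header and an organization without access both return `404`, a client can always send the header so that a `404` points at access instead. A rough sketch: the function name `create_webhook`, its arguments, and its messages are hypothetical, while the URL and headers come from this page.

```bash
# Hypothetical helper: POST the JSON body in $1 and save the response to file $2.
create_webhook() {
  # -o writes the body to a file; -w prints only the HTTP status code.
  http_code=$(curl -sS -o "$2" -w '%{http_code}' \
    https://api.anthropic.com/v1/organizations/webhooks \
    -H 'Content-Type: application/json' \
    -H 'anthropic-version: 2026-10-21' \
    -H 'anthropic-beta: webhooks-2026-10-07' \
    -H "Authorization: Bearer $ANTHROPIC_API_KEY" \
    -d "$1") || return 1

  case "$http_code" in
    200) echo 'created' ;;
    # Assumption: the beta header was sent, so a 404 most likely means
    # the feature is not turned on for this organization.
    404) echo 'not found: webhooks may not be turned on for this organization' >&2; return 1 ;;
    *)   echo "unexpected status $http_code" >&2; return 1 ;;
  esac
}
```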

## Headers

- `"anthropic-version": optional string`

  The version of the Claude API you want to use.

  Read more about [versioning and our version history](https://platform.claude.com/docs/en/api/versioning?sdk=http).

- `"anthropic-beta": array of AnthropicBeta`

  This endpoint is in beta: requests must send `webhooks-2026-10-07` in this header.

  - `string`

  - `"computer-use-2024-10-22"`

  - `"computer-use-2025-01-24"`

  - `"output-128k-2025-02-19"`

  - `"mcp-client-2025-04-04"`

  - `"mcp-client-2025-11-20"`

  - `"dev-full-thinking-2025-05-14"`

  - `"interleaved-thinking-2025-05-14"`

  - `"code-execution-2025-05-22"`

  - `"context-1m-2025-08-07"`

  - `"context-management-2025-06-27"`

  - `"model-context-window-exceeded-2025-08-26"`

  - `"fast-mode-2026-02-01"`

  - `"output-300k-2026-03-24"`

  - `"user-profiles-2026-03-24"`

  - `"user-profiles-2026-08-18"`

  - `"user-profiles-2026-09-04"`

  - `"advisor-tool-2026-03-01"`

  - `"managed-agents-2026-04-01"`

  - `"dreaming-2026-04-21"`

  - `"thinking-token-count-2026-05-13"`

  - `"server-side-fallback-2026-06-01"`

  - `"server-side-fallback-2026-07-01"`

  - `"fallback-credit-2026-06-01"`

  - `"fallback-credit-2026-07-01"`

  - `"agent-memory-2026-07-22"`

  - `"mid-conversation-tool-changes-2026-07-01"`

  - `"compact-2026-01-12"`

  - `"computer-use-2025-11-24"`

  - `"mcp-tunnels-2026-06-22"`

  - `"structured-outputs-2025-11-13"`

  - `"task-budgets-2026-03-13"`

  - `"thinking-display-updates-2026-08-18"`

  - `"mid-conversation-output-config-2026-07-01"`

  - `"thinking-binding-controls-2026-08-01"`

  - `"mid-conversation-system-clear-at-2026-08-21"`

  - `"compact-2026-09-04"`

  - `"inline-tools-2026-09-15"`

  - `"mcp-client-2026-09-15"`

  - `"ce-plugins-2026-09-01"`

  - `"spend-limit-reads-2026-09-26"`

  - `"telemetry-destinations-2026-08-11"`

  - `"webhooks-2026-10-07"`

  - `"admin-user-sign-out-2026-10-08"`

  - `"message-threads-2026-08-12"`

  - `"analytics-usage-cost-2026-08-24"`

  - `"experimental-claude-tag-2026-10-21"`

  - `"admin-ip-allowlist-2026-10-22"`

  - `"ce-claude-code-managed-settings-2026-10-06"`

  - `"ce-connectors-2026-09-16"`

  - `"ce-project-tags-2026-10-09"`

  - `"efs-2026-10-01"`

  - `"google-managed-data-controls-2026-09-01"`

  - `"mcp-client-2026-11-21"`

  - `"platform-efs-attestation-2026-11-05"`

  - `"resumption-2026-10-08"`

  - `"thinking-display-titles-2026-12-01"`

  - `"user-profiles-billing-2026-10-01"`
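
The header takes an array, so other beta names may accompany the required one. A small sketch that always includes `webhooks-2026-10-07`, assuming multiple values are sent comma-separated in one header; the helper name `beta_header` is hypothetical.

```bash
# Hypothetical helper: print an anthropic-beta header line that always
# starts with the required webhooks beta, followed by any extra names given.
beta_header() {
  value='webhooks-2026-10-07'
  for beta in "$@"; do
    # Skip the required name so it is not listed twice.
    # Assumption: multiple values are comma-separated.
    [ "$beta" = 'webhooks-2026-10-07' ] || value="$value,$beta"
  done
  printf 'anthropic-beta: %s\n' "$value"
}

beta_header user-profiles-2026-09-04
# → anthropic-beta: webhooks-2026-10-07,user-profiles-2026-09-04
```

The result can be passed to curl as `-H "$(beta_header)"`.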

## Body parameters

- `enabled_events: array of "external_key.failed" or "external_key.recovered" or "external_storage.failed" or 4 more`

  The event types to deliver to the endpoint. Must contain at least one event type.

  - `"external_key.failed"`

  - `"external_key.recovered"`

  - `"external_storage.failed"`

  - `"external_storage.recovered"`

  - `"user_profile.enforcement_action_opened"`

  - `"user_profile.enforcement_action_resolved"`

  - `"user_profile.program_status_updated"`

- `url: string`

  The HTTPS URL that deliveries are sent to.

  minLength: 1

- `description: optional string`

  Notes about the endpoint.

- `name: optional string`

  A short label for the endpoint.
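
The two required parameters can be checked locally before a request is sent. This sketch builds a body from an HTTPS URL and one or more of the event types listed above; the helper name `build_webhook_body` is hypothetical, and the server may apply checks beyond these.

```bash
# Hypothetical helper: print a JSON body from a URL ($1) and event types ($2...).
build_webhook_body() {
  url=$1
  shift

  # Reject characters that would need JSON escaping, then require HTTPS.
  case "$url" in
    *\"*|*\\*) echo 'url contains a quote or backslash' >&2; return 1 ;;
    https://?*) ;;
    *) echo 'url must be an HTTPS URL' >&2; return 1 ;;
  esac

  # enabled_events must contain at least one event type.
  [ "$#" -ge 1 ] || { echo 'at least one event type is required' >&2; return 1; }

  events=''
  for event in "$@"; do
    case "$event" in
      external_key.failed|external_key.recovered|\
      external_storage.failed|external_storage.recovered|\
      user_profile.enforcement_action_opened|\
      user_profile.enforcement_action_resolved|\
      user_profile.program_status_updated) ;;
      *) echo "unknown event type: $event" >&2; return 1 ;;
    esac
    # Prepend a comma only when the list already has an entry.
    events="${events:+$events,}\"$event\""
  done

  printf '{"enabled_events":[%s],"url":"%s"}\n' "$events" "$url"
}

build_webhook_body https://example.com/anthropic-webhooks external_key.failed
# → {"enabled_events":["external_key.failed"],"url":"https://example.com/anthropic-webhooks"}
```

The optional `name` and `description` fields are free text, so a JSON-aware tool is a safer way to add them than string concatenation.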

## Returns

- `BetaNewOrganizationWebhookEndpoint object`

  A new organization webhook endpoint, with its signing secret.

  - `id: string`

    ID of the webhook endpoint.

  - `created_at: string`

    When the endpoint was created, in RFC 3339 format.

    format: date-time

  - `description: string`

    Notes about the endpoint. An empty string when none were given.

  - `disabled_reason: string`

    Why Anthropic automatically disabled the endpoint. An empty string when the endpoint is enabled or when you disabled it yourself.

  - `enabled_events: array of "external_key.failed" or "external_key.recovered" or "external_storage.failed" or 4 more`

    The event types delivered to the endpoint.

    - `"external_key.failed"`

    - `"external_key.recovered"`

    - `"external_storage.failed"`

    - `"external_storage.recovered"`

    - `"user_profile.enforcement_action_opened"`

    - `"user_profile.enforcement_action_resolved"`

    - `"user_profile.program_status_updated"`

  - `name: string`

    A short label for the endpoint. An empty string when none was given.

  - `signing_secret: string`

    The secret (prefix `whsec_`) that Anthropic uses to sign deliveries to the endpoint. No other response returns it, so store it now. To replace it, regenerate the signing secret.

  - `state: BetaOrganizationWebhookEndpointState`

    Whether deliveries are sent to the endpoint.

    - `"disabled"`

    - `"enabled"`

  - `updated_at: string`

    When the endpoint was last changed, in RFC 3339 format.

    format: date-time

  - `url: string`

    The HTTPS URL that deliveries are sent to.
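
Read together, `state` and `disabled_reason` indicate who disabled an endpoint. A minimal sketch of that mapping, assuming the two field values have already been extracted from the response; the helper name `describe_endpoint` and its messages are hypothetical.

```bash
# Hypothetical helper: summarize an endpoint from its state ($1)
# and disabled_reason ($2).
describe_endpoint() {
  case "$1" in
    enabled) echo 'enabled' ;;
    disabled)
      # A non-empty reason means Anthropic disabled the endpoint automatically;
      # an empty one means you disabled it.
      if [ -n "${2:-}" ]; then
        printf 'disabled by Anthropic: %s\n' "$2"
      else
        echo 'disabled by you'
      fi
      ;;
    *) echo "unknown state: $1" >&2; return 1 ;;
  esac
}

describe_endpoint disabled ''
# → disabled by you
```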

## Example

```bash
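# Create an endpoint subscribed to two enforcement-action events.
# curl sends a POST because -d supplies a request body.
curl https://api.anthropic.com/v1/organizations/webhooks \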
    -H 'Content-Type: application/json' \
    -H 'anthropic-version: 2026-10-21' \
    -H 'anthropic-beta: webhooks-2026-10-07' \
    -H "Authorization: Bearer $ANTHROPIC_API_KEY" \
    -d '{
          "enabled_events": [
            "user_profile.enforcement_action_opened",
            "user_profile.enforcement_action_resolved"
          ],
          "url": "https://example.com/anthropic-webhooks",
          "name": "Enforcement actions"
        }'
```

### Response (200)

```json
{
  "id": "id",
  "created_at": "2019-12-27T18:11:19.117Z",
  "description": "description",
  "disabled_reason": "disabled_reason",
  "enabled_events": [
    "external_key.failed"
  ],
  "name": "name",
  "signing_secret": "signing_secret",
  "state": "disabled",
  "updated_at": "2019-12-27T18:11:19.117Z",
  "url": "url"
}
```