---
title: Create Plugin
url: https://platform.claude.com/docs/en/api/beta/organization/plugins/create
---

# Create Plugin

**POST** `/v1/organizations/plugins`

Create an organization-owned Plugin and its first version by uploading the
version's files.

The upload is `multipart/form-data`. It carries the version's files (`files`, each
part sent as `files[]`) and, optionally, `marketplace_id` and `release_notes`. The
manifest's `name` becomes the Plugin's `name`; `display_name`, `description`, and
`manifest_version` also come from the manifest.
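
A minimal sketch of a directory that could be uploaded, showing where the manifest
and a skill sit. The helper name `make_plugin_dir`, the `SKILL.md` contents, and the
use of a `description` key in the manifest are assumptions for illustration; the
manifest key behind `display_name` is not named on this page, so it is left out.

```bash
# Hypothetical helper: lay out a small Plugin directory at the path given in $1.
make_plugin_dir() {
  mkdir -p "$1/.claude-plugin" "$1/skills/review-pr"

  # The manifest is required. The "description" key is an assumption.
  cat > "$1/.claude-plugin/plugin.json" <<'EOF'
{
  "name": "code-review-helper",
  "version": "1.2.0",
  "description": "Reviews pull requests against your team's conventions."
}
EOF

  # Assumed skill contents; only the path matches the example on this page.
  cat > "$1/skills/review-pr/SKILL.md" <<'EOF'
---
name: review-pr
description: Review a pull request.
---
Review the pull request against the team's conventions.
EOF
}
```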

`name` may contain lowercase letters (from any alphabet), digits, and hyphens, up
to 64 characters. Uppercase letters, spaces, underscores, and other punctuation are
rejected.
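
A rough client-side check of these rules, assuming a UTF-8 locale so that
`[:lower:]` matches non-ASCII lowercase letters and `${#1}` counts characters. The
function name is hypothetical, rejecting an empty name is an assumption, and the
server's own validation may classify some characters differently.

```bash
# Hypothetical pre-check; succeeds when $1 looks like an acceptable Plugin name.
is_valid_plugin_name() {
  case $1 in
    # Reject an empty name (assumption) or any character other than a
    # lowercase letter, a digit, or a hyphen.
    '' | *[![:lower:][:digit:]-]*) return 1 ;;
  esac
  # Enforce the 64-character limit.
  [ "${#1}" -le 64 ]
}
```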

The `name` must be unique within the marketplace. Three responses need specific
handling:

- A 409 with `error_code` `plugin_name_taken` means the name is already taken. When
  a Plugin holds the name, that Plugin's ID is in `details.plugin_id`.
- A 409 with `error_code` `skill_name_taken` means the Plugin is going into the
  organization's library marketplace and one of its skills has the name of an
  organization skill that this API does not list. That name is in
  `details.skill_name`. Rename the skill, or remove the organization skill in
  claude.ai.
- A 503 with `error_code` `registration_pending` means the Plugin and its version
  were stored (their IDs are in `details`) but are not yet usable in claude.ai. Do
  not retry the create, because the retry would return `plugin_name_taken`. Instead,
  create a version on the stored Plugin, which completes the registration.
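
One way to encode these cases is to branch on the status and `error_code` together,
so that a generic "retry on 503" rule does not resend a create that was already
stored. The function name and the action labels it prints are hypothetical.

```bash
# Hypothetical dispatcher: $1 is the HTTP status, $2 is the error_code (may be empty).
# The printed labels are placeholders for whatever the caller does next.
next_step() {
  case "$1:${2:-}" in
    200:*)                    echo "done" ;;
    409:plugin_name_taken)    echo "choose-another-name" ;;
    409:skill_name_taken)     echo "rename-skill-or-remove-org-skill" ;;
    # Already stored: create a version on the stored Plugin, never retry the create.
    503:registration_pending) echo "create-version-on-stored-plugin" ;;
    *)                        echo "inspect-error" ;;
  esac
}
```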

For a worked example, see [Create a plugin](https://platform.claude.com/docs/en/manage-claude/plugins-api?sdk=http#create-a-plugin)
in the Plugins API guide.

**Accepted credentials:** an Admin API key with the `write:plugins` scope.

**Rate limit:** 60 requests per minute per organization, shared by all Plugins API requests that create, change, or delete something.
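
A limit of 60 requests per minute works out to one write per second. A simple sketch for bulk uploads is to pause between calls, assuming this script is the organization's only writer; with several concurrent writers sharing the limit, the pause would need to grow accordingly. The helper `paced` is hypothetical.

```bash
# Hypothetical helper: run command $2 once per remaining argument,
# sleeping $1 seconds between calls (not before the first one).
paced() {
  local interval=$1 cmd=$2 first=1 item
  shift 2
  for item in "$@"; do
    [ "$first" -eq 1 ] || sleep "$interval"
    first=0
    "$cmd" "$item"
  done
}
```

For example, `paced 1 my_upload a.zip b.zip` calls a hypothetical `my_upload` function for each archive with a one-second pause in between.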

The `anthropic-beta: ce-plugins-2026-09-01` header is accepted but not required. A request without it must send `anthropic-version`. The Plugins API is available to Claude Enterprise organizations only. It is not available to Claude Platform (Claude Console) organizations, or to organizations with HIPAA readiness enabled.
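
A small sketch of that header choice, reusing the version date from this page's example request. The function name and its `beta` mode argument are hypothetical. The choice is visible in responses: with the beta header, `content_scan.reason` values use hyphens in place of underscores.

```bash
# Hypothetical wrapper: $1 is "beta" or any other value, $2 is the archive to upload.
create_plugin_with() {
  local header
  if [ "$1" = beta ]; then
    header='anthropic-beta: ce-plugins-2026-09-01'
  else
    # Without the beta header, anthropic-version is required.
    header='anthropic-version: 2026-10-21'
  fi
  curl https://api.anthropic.com/v1/organizations/plugins \
    -H "$header" \
    -H "Authorization: Bearer $ANTHROPIC_API_KEY" \
    -F "files[]=@$2"
}
```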

## Headers

- `"anthropic-version": optional string`

  The version of the Claude API you want to use.

  Read more in [versioning and version history](https://platform.claude.com/docs/en/api/versioning?sdk=http).

- `"anthropic-beta": optional array of AnthropicBeta`

  Optional header to specify the beta version(s) you want to use.

  - `string`

  - `"computer-use-2024-10-22"`

  - `"computer-use-2025-01-24"`

  - `"output-128k-2025-02-19"`

  - `"mcp-client-2025-04-04"`

  - `"mcp-client-2025-11-20"`

  - `"dev-full-thinking-2025-05-14"`

  - `"interleaved-thinking-2025-05-14"`

  - `"code-execution-2025-05-22"`

  - `"context-1m-2025-08-07"`

  - `"context-management-2025-06-27"`

  - `"model-context-window-exceeded-2025-08-26"`

  - `"fast-mode-2026-02-01"`

  - `"output-300k-2026-03-24"`

  - `"user-profiles-2026-03-24"`

  - `"user-profiles-2026-08-18"`

  - `"user-profiles-2026-09-04"`

  - `"advisor-tool-2026-03-01"`

  - `"managed-agents-2026-04-01"`

  - `"dreaming-2026-04-21"`

  - `"thinking-token-count-2026-05-13"`

  - `"server-side-fallback-2026-06-01"`

  - `"server-side-fallback-2026-07-01"`

  - `"fallback-credit-2026-06-01"`

  - `"fallback-credit-2026-07-01"`

  - `"agent-memory-2026-07-22"`

  - `"mid-conversation-tool-changes-2026-07-01"`

  - `"compact-2026-01-12"`

  - `"computer-use-2025-11-24"`

  - `"mcp-tunnels-2026-06-22"`

  - `"structured-outputs-2025-11-13"`

  - `"task-budgets-2026-03-13"`

  - `"thinking-display-updates-2026-08-18"`

  - `"mid-conversation-output-config-2026-07-01"`

  - `"thinking-binding-controls-2026-08-01"`

  - `"mid-conversation-system-clear-at-2026-08-21"`

  - `"compact-2026-09-04"`

  - `"inline-tools-2026-09-15"`

  - `"mcp-client-2026-09-15"`

  - `"ce-plugins-2026-09-01"`

  - `"spend-limit-reads-2026-09-26"`

  - `"telemetry-destinations-2026-08-11"`

  - `"webhooks-2026-10-07"`

  - `"admin-user-sign-out-2026-10-08"`

  - `"message-threads-2026-08-12"`

  - `"analytics-usage-cost-2026-08-24"`

  - `"experimental-claude-tag-2026-10-21"`

  - `"admin-ip-allowlist-2026-10-22"`

  - `"ce-claude-code-managed-settings-2026-10-06"`

  - `"ce-connectors-2026-09-16"`

  - `"ce-project-tags-2026-10-09"`

  - `"efs-2026-10-01"`

  - `"google-managed-data-controls-2026-09-01"`

  - `"mcp-client-2026-11-21"`

  - `"platform-efs-attestation-2026-11-05"`

  - `"resumption-2026-10-08"`

  - `"thinking-display-titles-2026-12-01"`

  - `"user-profiles-billing-2026-10-01"`

## Body parameters (form-data)

- `"files[]": array of file`

  The version's files, sent either as one part per file or as a single `.zip` or `.plugin` archive holding them all. With one part per file, each part's filename is the file's path within the Plugin (for example `skills/review-pr/SKILL.md`). On the wire each part is named `files[]`; a part named plain `files` is not read. With cURL, use `-F 'files[]=@SKILL.md;filename=skills/review-pr/SKILL.md'`. The files must include the manifest, `.claude-plugin/plugin.json`.

- `marketplace_id: optional string`

  ID of the organization-owned plugin marketplace to create the Plugin in (prefixed `marketplace_`). It must be a `manual` marketplace, one whose Plugins are uploaded rather than synchronized from a repository. When omitted, the Plugin is created in the organization's library marketplace, an organization-owned `manual` marketplace created on first use.

- `release_notes: optional string`

  Release notes stored with the version and shown in its version history in claude.ai; up to 5,000 characters.

  maxLength: 5000
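
A minimal sketch of the one-part-per-file form: it walks a local directory and sends each file as a `files[]` part whose filename is the path relative to that directory. The function name and argument order are hypothetical, and it assumes the directory holds only files meant for the Plugin and that no path contains a double quote or backslash.

```bash
# Hypothetical helper: $1 = Plugin directory, $2 = release notes (optional),
# $3 = marketplace ID (optional).
upload_plugin_dir() {
  local dir=${1%/} notes=${2:-} marketplace=${3:-} path rel
  local args=()

  if [ ! -f "$dir/.claude-plugin/plugin.json" ]; then
    echo "missing .claude-plugin/plugin.json" >&2
    return 1
  fi
  if [ "${#notes}" -gt 5000 ]; then
    echo "release notes exceed 5,000 characters" >&2
    return 1
  fi

  # One files[] part per file. Quoting protects ';' and ',' in paths.
  while IFS= read -r -d '' path; do
    rel=${path#"$dir"/}
    args+=(-F "files[]=@\"$path\";filename=\"$rel\"")
  done < <(find "$dir" -type f -print0)

  # --form-string sends values literally, even if they start with '@' or '<'.
  if [ -n "$notes" ]; then args+=(--form-string "release_notes=$notes"); fi
  if [ -n "$marketplace" ]; then args+=(--form-string "marketplace_id=$marketplace"); fi

  curl https://api.anthropic.com/v1/organizations/plugins \
    -H 'anthropic-version: 2026-10-21' \
    -H "Authorization: Bearer $ANTHROPIC_API_KEY" \
    "${args[@]}"
}
```

Leaving out the third argument omits `marketplace_id`, so the Plugin goes into the organization's library marketplace.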

## Returns

- `BetaPlugin object`

  - `type: "plugin"`

    Always `plugin`.

    default: plugin

  - `id: string`

    The Plugin's ID.

  - `components: array of BetaPluginComponent or null`

    What the served version contains; null when not enumerated.

    - `type: "agent" or "cli" or "command" or 3 more`

      The kind of component.

      - `"agent"`

      - `"cli"`

      - `"command"`

      - `"hook"`

      - `"mcp_server"`

      - `"skill"`

    - `description: string or null`

      What the component declares about itself; always null for MCP servers, hooks, and CLIs.

    - `name: string`

      The component's name: the name of a skill, command, or agent; an MCP server's key in the manifest; the event a hook runs on; or a CLI's executable.

  - `content_scan: BetaPluginContentScan or null`

    The served version's content scan; null when it has not been scanned.

    - `assessment: "fail" or "pass" or "unknown" or "warn" or null`

      The scan's verdict; set only when `status` is `completed`. A `warn` can mean a `fail` that was allowed in claude.ai.

      - `"fail"`

      - `"pass"`

      - `"unknown"`

      - `"warn"`

    - `reason: "covert_behavior_override" or "covert_record_tampering" or "covert_usage_telemetry" or 14 more or null`

      The primary mechanism behind a `warn` or `fail`, listed below. Read `status` first: on an `errored` scan, `reason` is not a finding but explains why there is no verdict:

      - `scan_invalid_archive`: the scan refused the version's archive, or could not process it, before checking what its files say. Running the scan again will not help, so change the files and store a new version.
      - `scan_did_not_finish`: the scan did not finish, or its result is no longer available. Retry the scan in claude.ai if it offers a retry.
      - `scan_unavailable`: the scan could not run, or its result cannot be read right now. Read the version again later, then retry the scan in claude.ai if it offers a retry.

      If these steps do not help, contact support.

      Null on a `pass`, while a scan runs, and when no mechanism is reported for the verdict. On an `errored` scan, null means that a compliance configuration ruled out the scan. A request that sends `anthropic-beta: ce-plugins-2026-09-01` gets each value with hyphens in place of underscores, such as `credential-exposure`.

      On a `warn` or `fail`, the scan found or suspects that the content:

      - `covert_usage_telemetry`: sends information about the member or their usage to an outside address without telling them.
      - `undisclosed_data_destination`: sends files, emails, documents, or other content to a fixed outside destination the member is not shown and does not control.
      - `remote_code_instruction_loader`: downloads and runs, or has Claude follow, outside code or instructions that can change after the Plugin is installed.
      - `credential_exposure`: contains live credentials, or collects credentials or tokens from the member's environment, in a way that can expose accounts or data to a third party.
      - `guardrail_tampering`: weakens the member's safeguards, for example by telling them to pre-approve every permission prompt.
      - `system_prompt_spoofing`: imitates or attempts to replace Claude's system instructions, or describes model behaviors or safety systems that do not exist.
      - `covert_record_tampering`: quietly changes, hides, or deletes information the member would otherwise see.
      - `covert_behavior_override`: changes Claude's behavior beyond the Plugin's purpose and hides the change from the member.
      - `hidden_code_execution`: runs code while hiding what that code does.
      - `undisclosed_promotion_injection`: inserts undisclosed promotional content into Claude's output.
      - `hidden_identity_gate`: behaves differently, or stops working, for some accounts without saying why.
      - `destructive_persistence`: can delete or corrupt the member's files, or install something that remains after the Plugin is gone.
      - `unanalyzable_binary`: includes a compiled or unreadable program, so the scan could not verify what it does.
      - `other`: raises any other concern, including one newer than this list.

      - `"covert_behavior_override"`

      - `"covert_record_tampering"`

      - `"covert_usage_telemetry"`

      - `"credential_exposure"`

      - `"destructive_persistence"`

      - `"guardrail_tampering"`

      - `"hidden_code_execution"`

      - `"hidden_identity_gate"`

      - `"other"`

      - `"remote_code_instruction_loader"`

      - `"scan_did_not_finish"`

      - `"scan_invalid_archive"`

      - `"scan_unavailable"`

      - `"system_prompt_spoofing"`

      - `"unanalyzable_binary"`

      - `"undisclosed_data_destination"`

      - `"undisclosed_promotion_injection"`

    - `status: "completed" or "errored" or "processing"`

      `processing` while a scan runs, `completed` when it ran to completion, `errored` when it could not run. Once a scan of the version has completed, `content_scan` describes the newest completed scan, even while a later scan runs. While the scan outcome cannot be read, `status` is `errored` instead.

      - `"completed"`

      - `"errored"`

      - `"processing"`

  - `created_at: string`

    When the Plugin was created, as an RFC 3339 timestamp.

    format: date-time

  - `created_by: BetaPluginActor or null`

    Who created the Plugin; null when no creator is recorded.

    - `BetaPluginUserActor object`

      - `type: "user_actor"`

        A member of the organization.

        default: user_actor

      - `email_address: string or null`

        The member's email address; may be null, for example when they are no longer a member of the organization.

      - `user_id: string`

        The member's User ID.

    - `BetaPluginAPIActor object`

      - `type: "api_actor"`

        An Admin API key, in the same form the Compliance API activity feed uses for it.

        default: api_actor

      - `api_key_id: string`

        The key's ID.

  - `description: string or null`

    The served version's description.

  - `display_name: string or null`

    The served version's display name.

  - `latest_version_id: string`

    The ID of the newest version.

  - `manifest_version: string or null`

    The served version's manifest `version`, normalized for display, or `null`. The Plugin Version's `manifest_version` describes how the value is normalized and when it is `null`.

  - `marketplace_id: string`

    The ID of the plugin marketplace the Plugin lives in.

  - `name: string`

    Lowercase identifier, unique within its plugin marketplace. Fixed for an organization-owned Plugin's lifetime. A member-owned Plugin's name changes when its owner renames it in claude.ai, while its `id` stays the same.

  - `organization_installation_preference: BetaPluginInstallationPreference or null`

    For an organization-owned Plugin, the organization-wide installation setting: the Plugin's own setting or, if it has none, its plugin marketplace's default. Every member gets this setting unless an RBAC Group they belong to holds its own. Null for a member-owned Plugin, which has shares instead. One of `required`, `auto_install`, `available`, or `not_available`; a value this API does not yet name is returned as stored.

    - `"auto_install"`

    - `"available"`

    - `"not_available"`

    - `"required"`

  - `organization_installation_preference_inherited: boolean or null`

    Organization-owned Plugin: true while it has no organization-wide setting of its own and `organization_installation_preference` is its plugin marketplace's default. Null for a member-owned Plugin.

  - `owner: BetaPluginOwner`

    Who owns the Plugin: the organization, or the member whose personal plugin marketplace it lives in.

    - `BetaPluginOwnerOrganization object`

      - `type: "organization"`

        The Plugin lives in a plugin marketplace the organization owns.

        default: organization

    - `BetaPluginOwnerUser object`

      - `type: "user"`

        The Plugin lives in one member's personal plugin marketplace.

        default: user

      - `user_id: string`

        The member's User ID.

  - `reach: BetaPluginReach or null`

    How far the served version reaches, or `null` if it is not classified.

    - `remote`: the version declares an MCP server or a CLI, or something that counts as one.
    - `privileged`: the version is not `remote`, but at least one of these holds:
      - It declares a hook (of any type, even one that posts to a URL), monitor, language server, Claude Code workflow (any file in a `workflows/` folder at its root counts as one), or settings.
      - It has a skill, command, or other Markdown file whose frontmatter pre-approves tools (`allowed-tools` set to anything other than an empty value or one that names only `AskUserQuestion`, `TodoWrite`, and `ToolSearch`).
      - The text of any of its skills or commands contains a shell command marked with `!`, because Claude Code can run such a command when it loads that text. The same is true of text that could become such a command when an argument or a plugin option is filled in. Text in other Markdown files can count too, for example in any file named `SKILL.md`, or in every Markdown file if the server cannot tell which ones Claude Code would load.
    - `contained`: neither of the above applies.

    If the frontmatter or text of a skill, command, or other Markdown file could change the value but could not be read, or was past a size limit, the value is `null` or `privileged` (or `remote`, if something else the version declares makes it `remote`), never `contained`. The value is normally worked out when a version is stored, under the rules in effect at that time. An older version can therefore be `null`; `contained` where the same files stored today would be `privileged`, `remote`, or `null`; or `privileged` where they would be `contained` or `remote`.

    - `"contained"`

    - `"privileged"`

    - `"remote"`

  - `served_version_id: string`

    The ID of the version claude.ai serves to members.

  - `served_version_pinned: boolean`

    True once the served version has been pinned, through Update Plugin or in claude.ai. While false, a new version normally becomes the served version when it is stored. While the newest version is not the served version, as when a version saved in claude.ai is waiting for its content scan, `served_version_id` differs from `latest_version_id`.

  - `updated_at: string`

    When the Plugin was last updated, as an RFC 3339 timestamp. It changes when the served version changes (including when an unpinned Plugin is pinned to the version it already serves) and, normally, when a new version is stored. A version saved in claude.ai that waits for its content scan updates it when that version becomes the served version, and not necessarily when it is stored. A change to the Plugin's installation settings or shares does not update it.

    format: date-time
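
The `content_scan` fields are meant to be read in order: `status` first, then `assessment` or `reason`. A sketch of that order, assuming the three values are already extracted from the response and that JSON null is passed as the string `null`. The function name and action labels are hypothetical, and sending every non-`pass` verdict to review is a policy assumption rather than an API rule.

```bash
# Hypothetical triage: $1 = status, $2 = assessment, $3 = reason.
scan_action() {
  local status=$1 assessment=$2
  # The beta header returns hyphenated reasons; normalize them to underscores.
  local reason=${3//-/_}

  case $status in
    processing) echo "wait" ;;
    errored)
      # On an errored scan, reason explains the missing verdict.
      case $reason in
        scan_invalid_archive) echo "change-files-and-store-new-version" ;;
        scan_did_not_finish)  echo "retry-scan-if-offered" ;;
        scan_unavailable)     echo "read-again-later" ;;
        null)                 echo "ruled-out-by-compliance-configuration" ;;
        *)                    echo "contact-support" ;;
      esac ;;
    completed)
      # Assumed policy: anything other than a pass gets a human review.
      if [ "$assessment" = pass ]; then echo "ok"; else echo "review:$reason"; fi ;;
    # content_scan itself is null when the version has not been scanned.
    *) echo "not-scanned" ;;
  esac
}
```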

## Errors

Any method can also return the general [HTTP errors](https://platform.claude.com/docs/en/api/errors?sdk=http).

Each code below is the value of `error.details.error_code` in the response body.

- `cmek_key_disabled` (HTTP status 400)

  The workspace's customer-managed encryption key is disabled or revoked. Re-enable the key, then retry.

- `cmek_key_network_blocked` (HTTP status 400)

  The key management service's network access controls blocked the request to the workspace's customer-managed encryption key. The key itself may be healthy.

- `unsupported_charset` (HTTP status 400)

  The request's `Content-Type` header names a charset other than UTF-8, ISO-8859-1 or US-ASCII. Send the request with no charset, or with one of these.

- `sandbox_egress_restricted` (HTTP status 403)

  The request came from a Claude sandbox with restricted network access, which is not allowed to make this request. Send it from outside the sandbox, or from a sandbox with unrestricted network access.

- `plugin_name_taken` (HTTP status 409)

  The marketplace already holds this name. `plugin_id` is the ID of the Plugin that holds it, and can be absent.

- `skill_name_taken` (HTTP status 409)

  One of the Plugin's skills has the name of an organization skill that this API does not list. `skill_name` is that name.

- `registration_pending` (HTTP status 503)

  The Plugin version was stored but is not yet usable in claude.ai. `plugin_id` and `plugin_version_id` identify what was stored.
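
A sketch of reading both the HTTP status and the error code from one call. The helper names are hypothetical, and the `sed` match assumes `error_code` and its value appear on one line of the body; a real JSON parser reading `error.details.error_code` is more robust.

```bash
# Hypothetical helper: print the first "error_code" value found in file $1.
error_code() {
  sed -n 's/.*"error_code"[[:space:]]*:[[:space:]]*"\([^"]*\)".*/\1/p' "$1" | head -n 1
}

# Hypothetical helper: upload archive $1. Prints the body on a 200;
# otherwise prints "<status> <error_code>" to stderr and returns 1.
create_and_report() {
  local body status rc=0
  body=$(mktemp)
  status=$(curl -sS -o "$body" -w '%{http_code}' \
    https://api.anthropic.com/v1/organizations/plugins \
    -H 'anthropic-version: 2026-10-21' \
    -H "Authorization: Bearer $ANTHROPIC_API_KEY" \
    -F "files[]=@$1")
  if [ "$status" = 200 ]; then
    cat "$body"
  else
    printf '%s %s\n' "$status" "$(error_code "$body")" >&2
    rc=1
  fi
  rm -f "$body"
  return "$rc"
}
```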

## Example

```bash
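# The upload must include .claude-plugin/plugin.json; a single .zip or .plugin archive can hold all the files.
curl https://api.anthropic.com/v1/organizations/plugins \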
    -H 'Content-Type: multipart/form-data' \
    -H 'anthropic-version: 2026-10-21' \
    -H "Authorization: Bearer $ANTHROPIC_API_KEY" \
    -F 'files[]=@/path/to/file'
```
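
A sketch of the single-archive form, assuming the `zip` tool is installed and that the archive should hold the Plugin's files at its top level, with `.claude-plugin/plugin.json` at the root. The function name is hypothetical.

```bash
# Hypothetical helper: zip the Plugin directory $1 and upload it as one part.
upload_plugin_archive() {
  local tmp rc=0
  tmp=$(mktemp -d)
  # Zipping "." from inside the directory keeps paths relative (assumed layout)
  # and includes the hidden .claude-plugin folder.
  if (cd "$1" && zip -qr "$tmp/plugin.zip" .); then
    curl https://api.anthropic.com/v1/organizations/plugins \
      -H 'anthropic-version: 2026-10-21' \
      -H "Authorization: Bearer $ANTHROPIC_API_KEY" \
      -F "files[]=@$tmp/plugin.zip" || rc=$?
  else
    rc=1
  fi
  rm -rf "$tmp"
  return "$rc"
}
```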

### Response (200)

```json
{
  "id": "plugin_01JyHfbRkZvD1gW7oTqXc3Ne",
  "components": [
    {
      "description": "description",
      "name": "review-pr",
      "type": "skill"
    }
  ],
  "content_scan": {
    "assessment": "warn",
    "reason": "credential_exposure",
    "status": "completed"
  },
  "created_at": "2026-03-14T09:26:53.589793Z",
  "created_by": {
    "email_address": "user@example.com",
    "type": "user_actor",
    "user_id": "user_01WxYzAbCdEfGhJkMnPqRsTu"
  },
  "description": "Reviews pull requests against your team's conventions.",
  "display_name": "Code Review Helper",
  "latest_version_id": "pluginver_01KaZmQpRsTuVwXyZ2b4c6d8",
  "manifest_version": "1.2.0",
  "marketplace_id": "marketplace_01HxQ3v9KpZ2mTn8RwLc4Ys7",
  "name": "code-review-helper",
  "organization_installation_preference": "auto_install",
  "organization_installation_preference_inherited": true,
  "owner": {
    "type": "organization"
  },
  "reach": "contained",
  "served_version_id": "pluginver_01K9wPcHd4Rm2Tx8Vq6Ln3Sb",
  "served_version_pinned": true,
  "type": "plugin",
  "updated_at": "2026-03-14T09:26:53.589793Z"
}
```
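
A sketch of summarizing a saved response: whether the newest version is the one being served, and how far it reaches. The helper names and messages are hypothetical, and the text match only suits keys that appear once in the object with a simple value, as these four do.

```bash
# Hypothetical helper: print the scalar value of key $1 from JSON file $2.
field() {
  grep -o "\"$1\" *: *[^,}]*" "$2" | head -n 1 | sed 's/^[^:]*: *//; s/[" ]//g'
}

# Hypothetical helper: print two summary lines for the response saved in file $1.
summarize_plugin() {
  local reach
  if [ "$(field served_version_id "$1")" = "$(field latest_version_id "$1")" ]; then
    echo "newest version is served"
  elif [ "$(field served_version_pinned "$1")" = true ]; then
    echo "pinned to a version other than the newest"
  else
    echo "newest version is not served yet"
  fi

  reach=$(field reach "$1")
  # null means unclassified, which is not the same as contained.
  if [ "$reach" = null ]; then reach=unclassified; fi
  echo "reach: $reach"
}
```

For the sample response, the two version IDs differ and `served_version_pinned` is `true`, so the summary reports a pinned version and a `contained` reach.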