---
title: Create Plugin Version
url: https://platform.claude.com/docs/en/api/beta/organization/plugins/versions/create
---

# Create Plugin Version

**POST** `/v1/organizations/plugins/{plugin_id}/versions`

Add a version to an organization-owned Plugin by uploading the new version's
files. The new version becomes the one served to members unless the Plugin's served
version has been pinned.

The upload is the same `multipart/form-data` as creating a Plugin: the version's
files (`files`, each part sent as `files[]`) and optional `release_notes`. The uploaded manifest's `name`
must equal the Plugin's `name`. Returns the stored version; read the Plugin back to
see which version it serves.
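
The `name` requirement can be checked locally before uploading. This is a minimal sketch: `manifest_name_matches` is a hypothetical helper, and it assumes the first `"name"` key in `.claude-plugin/plugin.json` is the top-level one and contains no escaped quotes.

```bash
# Hypothetical helper: succeeds when the manifest's name equals the expected Plugin name.
# Assumption: the first "name" key in the file is the top-level one.
manifest_name_matches() {
  local dir=$1 expected=$2 name
  # Take the first "name": "..." pair and keep only its value.
  name=$(grep -o '"name"[[:space:]]*:[[:space:]]*"[^"]*"' "$dir/.claude-plugin/plugin.json" |
    head -n 1 | sed 's/.*"\([^"]*\)"$/\1/')
  if [[ $name != "$expected" ]]; then
    echo "manifest name '$name' does not equal Plugin name '$expected'" >&2
    return 1
  fi
}
```

For example, `manifest_name_matches ./my-plugin code-review` (both arguments hypothetical) returns a nonzero status on a mismatch. A JSON parser is the safer choice for manifests that nest another `name` key first.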

Only a Plugin in a `manual` marketplace accepts uploads; a Plugin synchronized from
a repository gets its versions from that repository. When the Plugin is in the
organization's library marketplace, a version is refused with a 409 if it adds a skill
that has the name of an organization skill this API does not list; `error_code` is
`skill_name_taken`, and `details.skill_name` holds that name. A 503 with `error_code`
`registration_pending` means the version was stored but is not yet usable; a later
request to create a version of the same Plugin completes its registration.
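
One way a client might react to `registration_pending` is to send a second create request. In this sketch, the function names, the single retry, and the `RETRY_DELAY` variable (default 5 seconds) are assumptions; the URL and headers follow this page's example request.

```bash
# Hypothetical helper: uploads one archive and prints the body, then the HTTP status on a last line.
create_version() {
  curl -sS -w '\n%{http_code}' \
    "https://api.anthropic.com/v1/organizations/plugins/$1/versions" \
    -H 'anthropic-version: 2026-10-21' \
    -H "Authorization: Bearer $ANTHROPIC_API_KEY" \
    -F "files[]=@$2"
}

# Hypothetical helper: repeats the create once when the first answer is registration_pending.
create_version_with_retry() {
  local attempt response http_status body
  for attempt in 1 2; do
    # Assumption: a short, fixed wait before the second attempt.
    (( attempt == 1 )) || sleep "${RETRY_DELAY:-5}"
    response=$(create_version "$1" "$2") || return 1
    http_status=${response##*$'\n'}  # text after the last newline
    body=${response%$'\n'*}          # text before the last newline
    # Any other answer, including a 409 skill_name_taken, ends the loop.
    [[ $http_status == 503 && $body == *'"registration_pending"'* ]] || break
  done
  printf '%s\n' "$body"
  [[ $http_status == 200 ]]
}
```

The retry is itself a create request; the sketch stops after two attempts.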

For a worked example, see [Create a version](https://platform.claude.com/docs/en/manage-claude/plugins-api?sdk=http#create-a-version)
in the Plugins API guide.

**Accepted credentials:** an Admin API key with the `write:plugins` scope.

**Rate limit:** 60 requests per minute per organization, shared by all Plugins API requests that create, change, or delete something.
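
A limit of 60 requests per minute averages one request per second, so a batch job can stay under it by pausing between calls. This sketch uses a hypothetical `paced` helper and assumes the script is the organization's only source of write requests, since the limit is shared.

```bash
# Hypothetical helper: runs a command once per argument, pausing one second between runs.
# Assumption: each run sends one request, and nothing else is using the shared limit.
paced() {
  local cmd=$1 first=1 arg
  shift
  for arg in "$@"; do
    (( first )) || sleep 1  # no pause before the first run
    first=0
    "$cmd" "$arg" || return  # stop at the first failure
  done
}
```

For example, `paced upload_one plugin_a plugin_b` calls a hypothetical `upload_one` function for each Plugin ID in turn.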

The `anthropic-beta: ce-plugins-2026-09-01` header is accepted but not required. A request without it must send `anthropic-version`. The Plugins API is available to Claude Enterprise organizations only. It is not available to Claude Platform (Claude Console) organizations, or to organizations with HIPAA readiness enabled.

## Path parameters

- `plugin_id: string`

  ID of the Plugin (prefixed `plugin_`).

## Headers

- `"anthropic-version": optional string`

  The version of the Claude API you want to use.

  Read more about versioning and our version history [here](https://platform.claude.com/docs/en/api/versioning?sdk=http).

- `"anthropic-beta": optional array of AnthropicBeta`

  Optional header to specify the beta version(s) you want to use.

  - `string`

  - `"computer-use-2024-10-22"`

  - `"computer-use-2025-01-24"`

  - `"output-128k-2025-02-19"`

  - `"mcp-client-2025-04-04"`

  - `"mcp-client-2025-11-20"`

  - `"dev-full-thinking-2025-05-14"`

  - `"interleaved-thinking-2025-05-14"`

  - `"code-execution-2025-05-22"`

  - `"context-1m-2025-08-07"`

  - `"context-management-2025-06-27"`

  - `"model-context-window-exceeded-2025-08-26"`

  - `"fast-mode-2026-02-01"`

  - `"output-300k-2026-03-24"`

  - `"user-profiles-2026-03-24"`

  - `"user-profiles-2026-08-18"`

  - `"user-profiles-2026-09-04"`

  - `"advisor-tool-2026-03-01"`

  - `"managed-agents-2026-04-01"`

  - `"dreaming-2026-04-21"`

  - `"thinking-token-count-2026-05-13"`

  - `"server-side-fallback-2026-06-01"`

  - `"server-side-fallback-2026-07-01"`

  - `"fallback-credit-2026-06-01"`

  - `"fallback-credit-2026-07-01"`

  - `"agent-memory-2026-07-22"`

  - `"mid-conversation-tool-changes-2026-07-01"`

  - `"compact-2026-01-12"`

  - `"computer-use-2025-11-24"`

  - `"mcp-tunnels-2026-06-22"`

  - `"structured-outputs-2025-11-13"`

  - `"task-budgets-2026-03-13"`

  - `"thinking-display-updates-2026-08-18"`

  - `"mid-conversation-output-config-2026-07-01"`

  - `"thinking-binding-controls-2026-08-01"`

  - `"mid-conversation-system-clear-at-2026-08-21"`

  - `"compact-2026-09-04"`

  - `"inline-tools-2026-09-15"`

  - `"mcp-client-2026-09-15"`

  - `"ce-plugins-2026-09-01"`

  - `"spend-limit-reads-2026-09-26"`

  - `"telemetry-destinations-2026-08-11"`

  - `"webhooks-2026-10-07"`

  - `"admin-user-sign-out-2026-10-08"`

  - `"message-threads-2026-08-12"`

  - `"analytics-usage-cost-2026-08-24"`

  - `"experimental-claude-tag-2026-10-21"`

  - `"admin-ip-allowlist-2026-10-22"`

  - `"ce-claude-code-managed-settings-2026-10-06"`

  - `"ce-connectors-2026-09-16"`

  - `"ce-project-tags-2026-10-09"`

  - `"efs-2026-10-01"`

  - `"google-managed-data-controls-2026-09-01"`

  - `"mcp-client-2026-11-21"`

  - `"platform-efs-attestation-2026-11-05"`

  - `"resumption-2026-10-08"`

  - `"thinking-display-titles-2026-12-01"`

  - `"user-profiles-billing-2026-10-01"`

## Body parameters (form-data)

- `"files[]": array of file`

  The version's files, sent either as one part per file, with each part's filename set to the file's path within the Plugin (for example `skills/review-pr/SKILL.md`), or as a single `.zip` or `.plugin` archive holding them all. Each part must be named `files[]`; a part named plain `files` is not read. With cURL, a part looks like `-F 'files[]=@SKILL.md;filename=skills/review-pr/SKILL.md'`. The files must include the manifest, `.claude-plugin/plugin.json`.

- `release_notes: optional string`

  Release notes stored with the version and shown in its version history in claude.ai; up to 5,000 characters.

  maxLength: 5000
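
The one-part-per-file form can be built from a local directory. This is a minimal sketch: `upload_plugin_dir` is a hypothetical helper, and it assumes the directory holds only the Plugin's files and that no path contains `;`, `,`, or `"`, which cURL treats specially in `-F` values.

```bash
# Hypothetical helper: upload_plugin_dir PLUGIN_ID DIR [RELEASE_NOTES]
# Assumption: DIR holds only the Plugin's files, with no ; , or " in any path.
upload_plugin_dir() {
  local plugin_id=$1 dir=${2%/} notes=${3:-} path
  local args=()

  if [[ ! -f $dir/.claude-plugin/plugin.json ]]; then
    echo 'missing .claude-plugin/plugin.json' >&2
    return 1
  fi
  if (( ${#notes} > 5000 )); then
    echo 'release_notes is longer than 5,000 characters' >&2
    return 1
  fi

  # One files[] part per file; the part's filename is the path relative to DIR.
  while IFS= read -r -d '' path; do
    args+=(-F "files[]=@$path;filename=${path#"$dir"/}")
  done < <(find "$dir" -type f -print0)

  # --form-string sends the value literally, even if it starts with @ or <.
  if [[ -n $notes ]]; then
    args+=(--form-string "release_notes=$notes")
  fi

  curl -sS "https://api.anthropic.com/v1/organizations/plugins/$plugin_id/versions" \
    -H 'anthropic-version: 2026-10-21' \
    -H "Authorization: Bearer $ANTHROPIC_API_KEY" \
    "${args[@]}"
}
```

For example, `upload_plugin_dir "$PLUGIN_ID" ./my-plugin 'Adds a review checklist.'` sends every file under the hypothetical `./my-plugin` directory along with the notes.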

## Returns

- `BetaPluginVersion object`

  - `type: "plugin_version"`

    Always `plugin_version`.

    default: plugin_version

  - `id: string`

    The version's ID.

  - `components: array of BetaPluginComponent or null`

    What the version contains; null when not enumerated.

    - `type: "agent" or "cli" or "command" or 3 more`

      The kind of component.

      - `"agent"`

      - `"cli"`

      - `"command"`

      - `"hook"`

      - `"mcp_server"`

      - `"skill"`

    - `description: string or null`

      What the component declares about itself; always null for MCP servers, hooks, and CLIs.

    - `name: string`

      The component's name: the name of a skill, command, or agent; an MCP server's key in the manifest; the event a hook runs on; or a CLI's executable.

  - `content_scan: BetaPluginContentScan or null`

    This version's content scan; null when it has not been scanned.

    - `assessment: "fail" or "pass" or "unknown" or "warn" or null`

      The scan's verdict; set only when `status` is `completed`. A `warn` can mean a `fail` that was allowed in claude.ai.

      - `"fail"`

      - `"pass"`

      - `"unknown"`

      - `"warn"`

    - `reason: "covert_behavior_override" or "covert_record_tampering" or "covert_usage_telemetry" or 14 more or null`

      The primary mechanism behind a `warn` or `fail`, listed below. Null on a `pass`, while a scan runs, and when no mechanism is reported for the verdict. A request that sends `anthropic-beta: ce-plugins-2026-09-01` gets each value with hyphens in place of underscores, such as `credential-exposure`.

      Read `status` first: on an `errored` scan, `reason` is not a finding but explains why there is no verdict:

      - `scan_invalid_archive`: the scan refused the version's archive, or could not process it, before checking what its files say. Running it again will not help, so change the files and store a new version.
      - `scan_did_not_finish`: the scan did not finish or its result is no longer available. Retry the scan in claude.ai if it offers a retry.
      - `scan_unavailable`: the scan could not run or its result cannot be read right now. Read the version again later, then retry the scan in claude.ai if it offers a retry.
      - null: a compliance configuration ruled out the scan.

      If these steps do not help, contact support.

      On a `warn` or `fail`, the scan found or suspects that the content:

      - `covert_usage_telemetry`: sends information about the member or their usage to an outside address without telling them.
      - `undisclosed_data_destination`: sends files, emails, documents, or other content to a fixed outside destination the member is not shown and does not control.
      - `remote_code_instruction_loader`: downloads and runs, or has Claude follow, outside code or instructions that can change after the Plugin is installed.
      - `credential_exposure`: contains live credentials, or collects credentials or tokens from the member's environment, in a way that can expose accounts or data to a third party.
      - `guardrail_tampering`: weakens the member's safeguards, for example by telling them to pre-approve every permission prompt.
      - `system_prompt_spoofing`: imitates or attempts to replace Claude's system instructions, or describes model behaviors or safety systems that do not exist.
      - `covert_record_tampering`: quietly changes, hides, or deletes information the member would otherwise see.
      - `covert_behavior_override`: changes Claude's behavior beyond the Plugin's purpose and hides the change from the member.
      - `hidden_code_execution`: runs code while hiding what that code does.
      - `undisclosed_promotion_injection`: inserts undisclosed promotional content into Claude's output.
      - `hidden_identity_gate`: behaves differently, or stops working, for some accounts without saying why.
      - `destructive_persistence`: can delete or corrupt the member's files, or install something that remains after the Plugin is gone.
      - `unanalyzable_binary`: includes a compiled or unreadable program, so the scan could not verify what it does.
      - `other`: raises any other concern, including one newer than this list.

      - `"covert_behavior_override"`

      - `"covert_record_tampering"`

      - `"covert_usage_telemetry"`

      - `"credential_exposure"`

      - `"destructive_persistence"`

      - `"guardrail_tampering"`

      - `"hidden_code_execution"`

      - `"hidden_identity_gate"`

      - `"other"`

      - `"remote_code_instruction_loader"`

      - `"scan_did_not_finish"`

      - `"scan_invalid_archive"`

      - `"scan_unavailable"`

      - `"system_prompt_spoofing"`

      - `"unanalyzable_binary"`

      - `"undisclosed_data_destination"`

      - `"undisclosed_promotion_injection"`

    - `status: "completed" or "errored" or "processing"`

      `processing` while a scan runs, `completed` when it ran to completion, `errored` when it could not run. Once a scan of the version has completed, `content_scan` describes the newest completed scan, even while a later scan runs. While the scan outcome cannot be read, `status` is `errored` instead.

      - `"completed"`

      - `"errored"`

      - `"processing"`

  - `created_at: string`

    When the version was created, in RFC 3339 format.

    format: date-time

  - `created_by: BetaPluginActor or null`

    Who uploaded this version; null when not recorded.

    - `BetaPluginUserActor object`

      - `type: "user_actor"`

        A member of the organization.

        default: user_actor

      - `email_address: string or null`

        The member's email address; may be null, for example when they are no longer a member of the organization.

      - `user_id: string`

        The member's User ID.

    - `BetaPluginAPIActor object`

      - `type: "api_actor"`

        An Admin API key, in the same form the Compliance API activity feed uses for it.

        default: api_actor

      - `api_key_id: string`

        The key's ID.

  - `description: string or null`

    The manifest's description; null when it declares none. The value can be longer than 500 characters, the limit on `description` in an uploaded manifest. This is because a description that the manifest takes from a `SKILL.md` is cut to its first 500 characters, and if the manifest's description is the first 500 characters of exactly one distinct skill `description` in `components`, that full skill `description` is returned instead.

  - `display_name: string or null`

    The manifest's display name; null when it declares none.

  - `manifest_version: string or null`

    The manifest's `version`, normalized for display: one leading `v` or `V` is dropped, and the result is returned only if it is 1 to 64 characters long, starts with a digit, and uses only ASCII letters, digits, `.`, `+`, and `-`; otherwise the value is `null`. For example, `"v1.4.0"` is returned as `"1.4.0"`, and `"latest"` as `null`. For a synchronized Plugin, the `version` of its `marketplace.json` entry can take the place of the manifest's `version`. The value is also `null` for a version stored before claude.ai began recording this field (August 2026).

  - `plugin_id: string`

    The Plugin's ID.

  - `reach: BetaPluginReach or null`

    How far the version reaches: `remote`, `privileged`, `contained`, or `null`, as defined on the Plugin's `reach`.

    - `"contained"`

    - `"privileged"`

    - `"remote"`

  - `release_notes: string or null`

    The release notes as supplied with the upload; null when none were supplied.
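
The rules for `manifest_version` and `description` can be restated as code to predict what a response will contain. This is a reading of those rules, not the service's implementation: both function names are hypothetical, the string `null` stands in for JSON null, and character counts assume a UTF-8 locale.

```bash
# Hypothetical helper: predicts manifest_version from the manifest's version.
normalize_manifest_version() {
  local LC_ALL=C             # keep the character ranges ASCII-only
  local v=${1#[vV]}          # drop at most one leading v or V
  local re='^[0-9][A-Za-z0-9.+-]{0,63}$'  # a digit plus up to 63 more characters
  if [[ $v =~ $re ]]; then
    printf '%s\n' "$v"
  else
    echo null
  fi
}

# Hypothetical helper: returned_description MANIFEST_DESCRIPTION [SKILL_DESCRIPTION...]
# Assumption: the locale is UTF-8, so ${skill:0:500} counts characters.
returned_description() {
  local manifest=$1 match='' distinct=0 skill
  shift
  for skill in "$@"; do
    [[ ${skill:0:500} == "$manifest" ]] || continue
    if (( distinct == 0 )); then
      match=$skill
      distinct=1
    elif [[ $skill != "$match" ]]; then
      distinct=2  # a second, different match makes the choice ambiguous
    fi
  done
  if (( distinct == 1 )); then
    printf '%s\n' "$match"
  else
    printf '%s\n' "$manifest"
  fi
}

normalize_manifest_version v1.4.0  # prints 1.4.0
normalize_manifest_version latest  # prints null
```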

## Errors

Any method can also return the general [HTTP errors](https://platform.claude.com/docs/en/api/errors?sdk=http).

Each code below is the value of `error.details.error_code` in the response body.

- `cmek_key_disabled` (HTTP status 400)

  The workspace's customer-managed encryption key is disabled or revoked. Re-enable the key, then retry.

- `cmek_key_network_blocked` (HTTP status 400)

  The key management service's network access controls blocked the request to the workspace's customer-managed encryption key. The key itself may be healthy.

- `unsupported_charset` (HTTP status 400)

  The request's `Content-Type` header names a charset other than UTF-8, ISO-8859-1, or US-ASCII. Send the request with no charset, or with one of these three.

- `sandbox_egress_restricted` (HTTP status 403)

  The request came from a Claude sandbox with restricted network access, which is not allowed to make this request. Send it from outside the sandbox, or from a sandbox with unrestricted network access.

- `skill_name_taken` (HTTP status 409)

  One of the Plugin's skills has the name of an organization skill that this API does not list. `details.skill_name` holds that name.

- `registration_pending` (HTTP status 503)

  The Plugin version was stored but is not yet usable in claude.ai. `plugin_id` and `plugin_version_id` identify what was stored.
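
A script can branch on these codes to report a next step. In this sketch, both helpers are hypothetical, the text match assumes `error_code` appears once in the body, and the advice for `cmek_key_network_blocked` and `skill_name_taken` is inferred from their descriptions.

```bash
# Hypothetical helper: reads a response body on stdin and prints the error_code value, if any.
# Assumption: "error_code" appears once, under error.details.
read_error_code() {
  grep -o '"error_code"[[:space:]]*:[[:space:]]*"[^"]*"' |
    head -n 1 | sed 's/.*"\([^"]*\)"$/\1/'
}

# Hypothetical helper: prints a suggested next step for an error code.
next_step() {
  case $1 in
    cmek_key_disabled)         echo 're-enable the key, then retry' ;;
    # Assumption: the fix lies in the key service's network rules.
    cmek_key_network_blocked)  echo 'check the key service network access controls' ;;
    unsupported_charset)       echo 'send no charset, or UTF-8, ISO-8859-1, or US-ASCII' ;;
    sandbox_egress_restricted) echo 'send the request from an unrestricted network' ;;
    # Assumption: renaming the skill avoids the conflict.
    skill_name_taken)          echo 'rename the conflicting skill' ;;
    registration_pending)      echo 'create a version later to complete it' ;;
    *)                         echo 'treat as a general HTTP error' ;;
  esac
}
```

For example, `next_step "$(read_error_code < response.json)"` reads a response saved in a hypothetical `response.json`.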

## Example

```bash
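# ANTHROPIC_API_KEY must be an Admin API key with the write:plugins scope.
# The upload must include .claude-plugin/plugin.json, for example inside a .zip or .plugin archive.
curl "https://api.anthropic.com/v1/organizations/plugins/$PLUGIN_ID/versions" \
    -H 'Content-Type: multipart/form-data' \
    -H 'anthropic-version: 2026-10-21' \
    -H "Authorization: Bearer $ANTHROPIC_API_KEY" \
    -F 'files[]=@/path/to/file'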
```

### Response (200)

```json
{
  "id": "pluginver_01KaZmQpRsTuVwXyZ2b4c6d8",
  "components": [
    {
      "description": "description",
      "name": "review-pr",
      "type": "skill"
    }
  ],
  "content_scan": {
    "assessment": "warn",
    "reason": "credential_exposure",
    "status": "completed"
  },
  "created_at": "2026-03-14T09:26:53.589793Z",
  "created_by": {
    "email_address": "user@example.com",
    "type": "user_actor",
    "user_id": "user_01WxYzAbCdEfGhJkMnPqRsTu"
  },
  "description": "Reviews pull requests against your team's conventions.",
  "display_name": "Code Review Helper",
  "manifest_version": "1.2.0",
  "plugin_id": "plugin_01JyHfbRkZvD1gW7oTqXc3Ne",
  "reach": "contained",
  "release_notes": "Adds a review checklist for database migrations.",
  "type": "plugin_version"
}
```
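
The meaning of `content_scan.reason` depends on `status`, so a client should branch on `status` first. This sketch uses a hypothetical `scan_action` helper and assumes the three fields were already extracted from the response, with JSON null passed as the string `null`.

```bash
# Hypothetical helper: scan_action STATUS ASSESSMENT REASON
# Assumption: JSON null is passed as the string "null".
scan_action() {
  local scan_status=$1 assessment=$2
  local reason=${3//-/_}  # the beta header returns hyphens; normalize to underscores
  case $scan_status in
    processing) echo 'wait for the scan' ;;
    completed)  echo "$assessment: $reason" ;;
    errored)
      # Here reason explains the missing verdict; it is not a finding.
      case $reason in
        scan_invalid_archive) echo 'change the files and store a new version' ;;
        scan_did_not_finish)  echo 'retry the scan in claude.ai if offered' ;;
        scan_unavailable)     echo 'read the version again later' ;;
        null)                 echo 'scan ruled out by a compliance configuration' ;;
        *)                    echo 'contact support' ;;  # assumption for unlisted values
      esac
      ;;
  esac
}

# The values from the sample response.
scan_action completed warn credential_exposure  # prints warn: credential_exposure
```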