---
title: Create RBAC Group
url: https://platform.claude.com/docs/en/api/beta/organization/rbac_groups/create
---

# Create RBAC Group

**POST** `/v1/organizations/rbac_groups`

Create an RBAC Group in the Claude Enterprise tenant. Groups created through this API have their `source_type` set to `"direct"`.

The RBAC Groups API is available to Claude Enterprise organizations only.

## Headers

- `"anthropic-version": optional string`

  The version of the Claude API you want to use.

  Read more about [versioning and our version history](https://platform.claude.com/docs/en/api/versioning?sdk=http).

## Body parameters

- `name: string`

  Name of the RBAC Group. Uniqueness is not enforced, so several groups can share the same name.

  minLength: 1, maxLength: 255
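Checking the length limits locally can catch an invalid `name` before a request is sent. This is a minimal sketch: `build_group_body` is a hypothetical helper, and it assumes that the name contains no control characters.

```bash
# Hypothetical helper: prints the JSON request body for a group name,
# or returns 1 if the name is outside the 1 to 255 length range.
build_group_body() {
  local name escaped
  name=$1
  if [ "${#name}" -lt 1 ] || [ "${#name}" -gt 255 ]; then
    echo "name must be 1 to 255 characters long" >&2
    return 1
  fi
  # Escape backslashes and double quotes so the JSON string stays valid.
  # Assumption: the name has no control characters such as newlines.
  escaped=$(printf '%s' "$name" | sed 's/[\\"]/\\&/g')
  printf '{"name": "%s"}\n' "$escaped"
}

build_group_body "Engineering"  # prints {"name": "Engineering"}
```

For names that may contain arbitrary input, a real JSON encoder is a safer choice than the `sed` escape.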

## Returns

- `BetaRBACGroup object`

  - `type: "rbac_group"`

    Object type.

    For RBAC Groups, this is always `"rbac_group"`.

    default: rbac_group

  - `id: string`

    ID of the RBAC Group.

  - `created_at: string`

    RFC 3339 timestamp of when the RBAC Group was created.

    format: date-time

  - `name: string`

    Name of the RBAC Group. Uniqueness is not enforced.

  - `role_ids: array of string or null`

    RBAC Role IDs attached to this RBAC Group. Role attachment is managed in the admin settings and is read-only through this API. `null` means role data was temporarily unavailable, not that the group has no roles; retry to tell this case apart from an empty list.

  - `source_type: "direct" or "scim"`

    How the RBAC Group was created: `"direct"` for groups created directly (for example, in the organization's admin settings), `"scim"` for groups provisioned by the identity provider.

    - `"direct"`

    - `"scim"`

  - `updated_at: string`

    RFC 3339 timestamp of when the RBAC Group was last updated.

    format: date-time
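A client should treat `role_ids: null` differently from `role_ids: []`. The sketch below shows one way to separate the cases; `role_ids_state` and its output labels are hypothetical, and it uses plain text matching in place of a JSON parser, assuming the input is a single group object.

```bash
# Hypothetical helper: reads one group object on stdin and classifies role_ids.
# Assumption: the input holds a single group, so role_ids appears only once.
role_ids_state() {
  local compact
  # Drop all whitespace so pretty-printed and compact JSON match the same way.
  compact=$(tr -d '[:space:]')
  case $compact in
    *'"role_ids":null'*) echo "unavailable" ;;  # role data missing for now
    *'"role_ids":[]'*)   echo "none" ;;         # group has no roles attached
    *'"role_ids":['*)    echo "attached" ;;     # at least one role ID present
    *) echo "role_ids not found" >&2; return 1 ;;
  esac
}

echo '{"role_ids": null}' | role_ids_state  # prints unavailable
echo '{"role_ids": []}' | role_ids_state    # prints none
```

Since group names are not unique, repeating the create request could produce a second group, so reading the existing group back by its `id` is likely the safer way to retry.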

## Errors

In addition to the error codes listed here, any method can return the general [HTTP errors](https://platform.claude.com/docs/en/api/errors?sdk=http).

Each code below is the value of `error.details.error_code` in the response body.

- `sandbox_egress_restricted` (HTTP status 403)

  The request came from a Claude sandbox with restricted network access, and such sandboxes are not allowed to make this request. Send it from outside the sandbox, or from a sandbox with unrestricted network access.
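A script can branch on the HTTP status and `error_code` together to report this failure clearly. In this minimal sketch, `explain_error` and its messages are hypothetical, the sample body shows only the `error.details.error_code` path, and it assumes `error_code` appears once in the body.

```bash
# Hypothetical helper: takes an HTTP status and a response body,
# then prints a short explanation of the failure.
explain_error() {
  local http_status body code
  http_status=$1
  body=$2
  # Extract error_code by text matching.
  # Assumption: the key appears once, under error.details.
  code=$(printf '%s' "$body" | tr -d '[:space:]' |
    sed -n 's/.*"error_code":"\([^"]*\)".*/\1/p')
  if [ "$http_status" = "403" ] && [ "$code" = "sandbox_egress_restricted" ]; then
    echo "blocked: resend from outside the restricted sandbox"
  else
    echo "general HTTP error: status $http_status"
  fi
}

# Illustrative body trimmed to the documented path; real bodies may hold more fields.
explain_error 403 '{"error": {"details": {"error_code": "sandbox_egress_restricted"}}}'
```

Checking the code as well as the status keeps this case separate from any other 403 response.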

## Example

```bash
# Passing -d makes curl send the request as a POST.
curl https://api.anthropic.com/v1/organizations/rbac_groups \
    -H 'Content-Type: application/json' \
    -H 'anthropic-version: 2026-10-21' \
    -H "Authorization: Bearer $ANTHROPIC_API_KEY" \
    -d '{
          "name": "Engineering"
        }'
```

### Response (200)

```json
{
  "id": "rbac_group_012rppKaSVsmTo6NqRDXQXNF",
  "created_at": "2024-10-30T23:58:27.427722Z",
  "name": "Engineering",
  "role_ids": [
    "rbac_role_016J8xVtKpDq3Wy9ZmN2hR4s"
  ],
  "source_type": "direct",
  "type": "rbac_group",
  "updated_at": "2024-10-30T23:58:27.427722Z"
}
```
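Because names do not identify a group uniquely, scripts usually need to keep the returned `id`. The sketch below wraps the example request in a hypothetical `create_rbac_group` function and prints only the `id`; it assumes the response is a single group object shaped like the 200 response.

```bash
# Hypothetical wrapper: takes a JSON body, creates the group, prints its id.
create_rbac_group() {
  local response
  # --fail makes curl exit non-zero on HTTP errors (status 400 and above);
  # -sS hides the progress meter but still reports failures.
  response=$(curl -sS --fail https://api.anthropic.com/v1/organizations/rbac_groups \
    -H 'Content-Type: application/json' \
    -H 'anthropic-version: 2026-10-21' \
    -H "Authorization: Bearer $ANTHROPIC_API_KEY" \
    -d "$1") || return 1
  # Assumption: "id" appears once, as the top-level group ID.
  printf '%s' "$response" | tr -d '[:space:]' |
    sed -n 's/.*"id":"\([^"]*\)".*/\1/p'
}
```

With `ANTHROPIC_API_KEY` exported, `group_id=$(create_rbac_group '{"name": "Engineering"}')` stores the new ID. Note that `--fail` discards the error body, so drop it if you need to inspect `error.details.error_code`.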