---
title: Create Service Account
url: https://platform.claude.com/docs/en/api/beta/organization/service_accounts/create
---

# Create Service Account

**POST** `/v1/organizations/service_accounts`

**Requires an OAuth access token with the `org:admin` scope**, from `ant auth login --scope org:admin` or a workload identity federation rule; Admin API keys are not accepted. See [Manage WIF with the Admin API](https://platform.claude.com/docs/en/manage-claude/wif-admin-api?sdk=http).

Create a service account.

A service account is a named workload identity that federation rules target. Its `organization_role` is `developer` (default) or `admin`. A token with the `org:admin` scope can do only what the service account's roles allow. To create an `admin`-role service account, you may need an interactive credential (a user OAuth token or a Console session). See [Permissions and constraints](https://platform.claude.com/docs/en/manage-claude/wif-admin-api?sdk=http#permissions-and-constraints).
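
Because the role defaults to `developer`, an `admin`-role service account must be requested explicitly. The sketch below shows one way to do that. The function name `create_admin_service_account` and the variable `ANTHROPIC_OAUTH_TOKEN` are hypothetical; the variable is assumed to hold an interactive user OAuth token with the `org:admin` scope.

```bash
# Hypothetical wrapper: create a service account with the admin role.
# Assumption: ANTHROPIC_OAUTH_TOKEN holds a user OAuth token with org:admin.
# Assumption: $1 is already a valid slug, so it needs no JSON escaping.
create_admin_service_account() {
  curl https://api.anthropic.com/v1/organizations/service_accounts \
      -H 'Content-Type: application/json' \
      -H 'anthropic-version: 2026-10-21' \
      -H "Authorization: Bearer $ANTHROPIC_OAUTH_TOKEN" \
      -d "{\"name\": \"$1\", \"organization_role\": \"admin\"}"
}
```

For example, `create_admin_service_account ci-deploy-bot` requests an `admin`-role account named `ci-deploy-bot`.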

## Headers

- `"anthropic-version": optional string`

  The version of the Claude API you want to use.

  See [versioning and version history](https://platform.claude.com/docs/en/api/versioning?sdk=http) for details.

- `"anthropic-beta": optional array of AnthropicBeta`

  One or more beta versions you want to use.

  - `string`

  - `"computer-use-2024-10-22"`

  - `"computer-use-2025-01-24"`

  - `"output-128k-2025-02-19"`

  - `"mcp-client-2025-04-04"`

  - `"mcp-client-2025-11-20"`

  - `"dev-full-thinking-2025-05-14"`

  - `"interleaved-thinking-2025-05-14"`

  - `"code-execution-2025-05-22"`

  - `"context-1m-2025-08-07"`

  - `"context-management-2025-06-27"`

  - `"model-context-window-exceeded-2025-08-26"`

  - `"fast-mode-2026-02-01"`

  - `"output-300k-2026-03-24"`

  - `"user-profiles-2026-03-24"`

  - `"user-profiles-2026-08-18"`

  - `"user-profiles-2026-09-04"`

  - `"advisor-tool-2026-03-01"`

  - `"managed-agents-2026-04-01"`

  - `"dreaming-2026-04-21"`

  - `"thinking-token-count-2026-05-13"`

  - `"server-side-fallback-2026-06-01"`

  - `"server-side-fallback-2026-07-01"`

  - `"fallback-credit-2026-06-01"`

  - `"fallback-credit-2026-07-01"`

  - `"agent-memory-2026-07-22"`

  - `"mid-conversation-tool-changes-2026-07-01"`

  - `"compact-2026-01-12"`

  - `"computer-use-2025-11-24"`

  - `"mcp-tunnels-2026-06-22"`

  - `"structured-outputs-2025-11-13"`

  - `"task-budgets-2026-03-13"`

  - `"thinking-display-updates-2026-08-18"`

  - `"mid-conversation-output-config-2026-07-01"`

  - `"thinking-binding-controls-2026-08-01"`

  - `"mid-conversation-system-clear-at-2026-08-21"`

  - `"compact-2026-09-04"`

  - `"inline-tools-2026-09-15"`

  - `"mcp-client-2026-09-15"`

  - `"ce-plugins-2026-09-01"`

  - `"spend-limit-reads-2026-09-26"`

  - `"telemetry-destinations-2026-08-11"`

  - `"webhooks-2026-10-07"`

  - `"admin-user-sign-out-2026-10-08"`

  - `"message-threads-2026-08-12"`

  - `"analytics-usage-cost-2026-08-24"`

  - `"experimental-claude-tag-2026-10-21"`

  - `"admin-ip-allowlist-2026-10-22"`

  - `"ce-claude-code-managed-settings-2026-10-06"`

  - `"ce-connectors-2026-09-16"`

  - `"ce-project-tags-2026-10-09"`

  - `"efs-2026-10-01"`

  - `"google-managed-data-controls-2026-09-01"`

  - `"mcp-client-2026-11-21"`

  - `"platform-efs-attestation-2026-11-05"`

  - `"resumption-2026-10-08"`

  - `"thinking-display-titles-2026-12-01"`

  - `"user-profiles-billing-2026-10-01"`
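
The `anthropic-beta` header takes an array. This minimal sketch builds it on the command line, assuming multiple values are sent comma-separated in a single header. The helper name `beta_header` is hypothetical, and the two beta values are arbitrary picks from the list, not requirements of this endpoint.

```bash
# Hypothetical helper: join beta names into one anthropic-beta header line.
# Assumption: multiple values are comma-separated in a single header.
beta_header() {
  local IFS=','  # "$*" joins the arguments with the first character of IFS
  printf 'anthropic-beta: %s\n' "$*"
}

beta_header "managed-agents-2026-04-01" "webhooks-2026-10-07"
# prints: anthropic-beta: managed-agents-2026-04-01,webhooks-2026-10-07
```

The result can be passed to `curl` as `-H "$(beta_header "managed-agents-2026-04-01")"`.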

## Body parameters

- `name: string`

  Slug identifier (lowercase letters, digits, and hyphens). Must be unique within the organization; a duplicate name returns HTTP status 409.

  minLength: 1, maxLength: 255

- `description: optional string or null`

  Optional free-text description.

  maxLength: 2000

- `organization_role: optional "admin" or "developer"`

  Org-level role. Defaults to `developer`.

  - `"admin"`

  - `"developer"`
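
The constraints on `name` and `organization_role` can be checked locally before a request is sent. This is a sketch, assuming "lowercase" means ASCII `a` to `z` and that the server may enforce rules beyond those listed here. The helper names `is_valid_name` and `build_body` are hypothetical.

```bash
# Hypothetical helper: succeed if $1 is 1 to 255 characters of a-z, 0-9, or "-".
# Assumption: "lowercase" means ASCII letters only.
is_valid_name() {
  local LC_ALL=C  # keep the a-z range ASCII-only
  [ "${#1}" -ge 1 ] && [ "${#1}" -le 255 ] || return 1
  case "$1" in
    *[!a-z0-9-]*) return 1 ;;  # contains a disallowed character
  esac
  return 0
}

# Hypothetical helper: print a JSON body for a name and an optional role.
build_body() {
  local name="$1"
  local role="${2:-developer}"  # mirrors the documented default
  is_valid_name "$name" || { echo "invalid name: $name" >&2; return 1; }
  case "$role" in
    admin|developer) ;;
    *) echo "invalid role: $role" >&2; return 1 ;;
  esac
  printf '{"name": "%s", "organization_role": "%s"}\n' "$name" "$role"
}

build_body "ci-deploy-bot"
# prints: {"name": "ci-deploy-bot", "organization_role": "developer"}
```

The sketch leaves out `description` because free text needs real JSON escaping, which `printf` does not do. Uniqueness can only be checked by the server.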

## Returns

- `BetaServiceAccount object`

  Named non-human identity within the caller's organization.

  A service account is a pure identity: a name and an organization. Authorization lives on whatever references it (federation rules).

  - `type: "service_account"`

    default: service_account

  - `id: string`

    Tagged ID of the service account.

  - `archived_at: string or null`

    When this service account was archived. `null` if it is not archived.

    format: date-time

  - `archived_by_actor_id: string or null`

    Tagged ID (`user_`/`svac_`) of the actor that archived this service account.

  - `created_at: string`

    When this service account was created.

    format: date-time

  - `created_by_actor_id: string or null`

    Tagged ID (`user_`/`svac_`) of the actor that created this service account.

  - `description: string or null`

    Optional free-text description.

  - `name: string`

    Admin-chosen slug identifier.

  - `organization_role: "admin" or "developer"`

    Org-level role. A token with the `org:admin` scope can do only what the service account's roles allow. Rules that grant `org:admin` are managed in the Console.

    - `"admin"`

    - `"developer"`

  - `updated_at: string`

    When this service account was last updated.

    format: date-time

  - `updated_by_actor_id: string or null`

    Tagged ID (`user_`/`svac_`) of the actor that last updated this service account.
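
The three `*_by_actor_id` fields carry a prefix that identifies the kind of actor. This minimal sketch branches on that prefix, assuming `user_` marks a user and `svac_` marks a service account. The helper name `actor_kind` and its output labels are hypothetical.

```bash
# Hypothetical helper: classify a tagged actor ID by its prefix.
# Assumption: user_ marks a user and svac_ marks a service account.
actor_kind() {
  case "$1" in
    user_*)  echo "user" ;;
    svac_*)  echo "service_account" ;;
    ""|null) echo "none" ;;     # these fields are nullable
    *)       echo "unknown" ;;  # tolerate prefixes not listed here
  esac
}

actor_kind "svac_01SDCCSbTxrXDpWc1phhtcfK"
# prints: service_account
```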

## Errors

Like any method, this one can return the general [HTTP errors](https://platform.claude.com/docs/en/api/errors?sdk=http) in addition to the codes listed here.

Each code below is the value of `error.details.error_code` in the response body.

- `sandbox_egress_restricted` (HTTP status 403)

  The request came from a Claude sandbox with restricted network access, and such sandboxes are not allowed to make this request. Send it from outside the sandbox, or from a sandbox with unrestricted network access.
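
A caller can separate these outcomes by HTTP status and error code. The sketch below assumes that `ANTHROPIC_OAUTH_TOKEN` (a hypothetical variable name) holds an `org:admin` OAuth token. The function name `create_service_account` and its exit codes are also hypothetical.

```bash
# Hypothetical wrapper: print the response body on success.
# Hypothetical exit codes: 0 created, 2 duplicate name, 3 sandbox blocked, 1 other.
# Assumption: ANTHROPIC_OAUTH_TOKEN holds an org:admin OAuth token.
# Assumption: $1 is already a valid slug, so it needs no JSON escaping.
create_service_account() {
  local response http_status body
  # -w appends the HTTP status code on its own final line.
  response=$(curl -sS -w '\n%{http_code}' \
      https://api.anthropic.com/v1/organizations/service_accounts \
      -H 'Content-Type: application/json' \
      -H 'anthropic-version: 2026-10-21' \
      -H "Authorization: Bearer $ANTHROPIC_OAUTH_TOKEN" \
      -d "{\"name\": \"$1\"}") || return 1
  http_status=$(printf '%s\n' "$response" | tail -n 1)  # last line
  body=$(printf '%s\n' "$response" | sed '$d')          # everything before it

  case "$http_status" in
    200)
      printf '%s\n' "$body"
      return 0 ;;
    409)  # A duplicate name returns 409.
      echo "name already exists: $1" >&2
      return 2 ;;
    403)
      case "$body" in
        *sandbox_egress_restricted*)
          echo "blocked by sandbox network restrictions" >&2
          return 3 ;;
      esac ;;
  esac
  echo "request failed with HTTP $http_status" >&2
  return 1
}
```

The substring match on the body keeps the sketch free of dependencies; a JSON parser reading `error.details.error_code` would be stricter.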

## Example

```bash
curl https://api.anthropic.com/v1/organizations/service_accounts \
    -H 'Content-Type: application/json' \
    -H 'anthropic-version: 2026-10-21' \
    -H "Authorization: Bearer $ANTHROPIC_API_KEY" \
    -d '{
          "name": "ci-deploy-bot"
        }'
```

### Response (200)

```json
{
  "id": "svac_01SDCCSbTxrXDpWc1phhtcfK",
  "archived_at": "2019-12-27T18:11:19.117Z",
  "archived_by_actor_id": "archived_by_actor_id",
  "created_at": "2024-10-30T23:58:27.427722Z",
  "created_by_actor_id": "created_by_actor_id",
  "description": "description",
  "name": "ci-deploy-bot",
  "organization_role": "admin",
  "type": "service_account",
  "updated_at": "2024-10-30T23:58:27.427722Z",
  "updated_by_actor_id": "updated_by_actor_id"
}
```