---
title: Create Service Account Workspace Member
url: https://platform.claude.com/docs/en/api/beta/organization/workspaces/service_accounts/add
---

# Create Service Account Workspace Member

**POST** `/v1/organizations/workspaces/{workspace_id}/service_accounts`

**Requires an OAuth access token with the `org:admin` scope**, obtained from `ant auth login --scope org:admin` or through a workload identity federation (WIF) rule. Admin API keys are not accepted. See [Manage WIF with the Admin API](https://platform.claude.com/docs/en/manage-claude/wif-admin-api?sdk=http).

Add a service account to a workspace with the given `workspace_role`.

The role determines what the service account can do in the workspace and
which workspace-scoped permissions it can be granted when authenticating
through federation. Every service account is already an implicit
`workspace_user` member of the default workspace; adding it explicitly
assigns the chosen role instead. If the service account is already an
explicit member of the workspace, its `workspace_role` is replaced with the
value supplied here. Requests that target an archived workspace return 400,
and requests that add an archived service account are rejected.
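
The rules above can be summarized as a small decision table. The sketch below makes no API call: `predict_outcome`, its arguments, and its messages are hypothetical.

```bash
# Hypothetical helper that mirrors the documented behavior locally.
# Usage: predict_outcome WORKSPACE_STATE ACCOUNT_STATE MEMBERSHIP ROLE
#   WORKSPACE_STATE, ACCOUNT_STATE: active | archived
#   MEMBERSHIP: none | implicit | explicit
predict_outcome() {
  workspace_state=$1
  account_state=$2
  membership=$3
  role=$4

  if [ "$workspace_state" = "archived" ]; then
    echo "rejected: archived workspace (400)"
  elif [ "$account_state" = "archived" ]; then
    echo "rejected: archived service account"
  elif [ "$membership" = "explicit" ]; then
    echo "role replaced with $role"
  else
    # Covers both a new member and the implicit default-workspace member.
    echo "added explicitly as $role"
  fi
}

predict_outcome active active implicit workspace_developer  # added explicitly as workspace_developer
predict_outcome active active explicit workspace_user       # role replaced with workspace_user
predict_outcome archived active none workspace_admin        # rejected: archived workspace (400)
```

Because an existing explicit role is replaced rather than rejected, the same request serves both to add a member and to change its role.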

## Path parameters

- `workspace_id: string`

  Tagged ID (`wrkspc_...`) of the workspace to add the service account to.

## Headers

- `"anthropic-version": optional string`

  The version of the Claude API you want to use.

  Read more about [versioning and the version history](https://platform.claude.com/docs/en/api/versioning?sdk=http).

- `"anthropic-beta": optional array of AnthropicBeta`

  Optional header to specify the beta version(s) you want to use.

  - `string`

  - `"computer-use-2024-10-22"`

  - `"computer-use-2025-01-24"`

  - `"output-128k-2025-02-19"`

  - `"mcp-client-2025-04-04"`

  - `"mcp-client-2025-11-20"`

  - `"dev-full-thinking-2025-05-14"`

  - `"interleaved-thinking-2025-05-14"`

  - `"code-execution-2025-05-22"`

  - `"context-1m-2025-08-07"`

  - `"context-management-2025-06-27"`

  - `"model-context-window-exceeded-2025-08-26"`

  - `"fast-mode-2026-02-01"`

  - `"output-300k-2026-03-24"`

  - `"user-profiles-2026-03-24"`

  - `"user-profiles-2026-08-18"`

  - `"user-profiles-2026-09-04"`

  - `"advisor-tool-2026-03-01"`

  - `"managed-agents-2026-04-01"`

  - `"dreaming-2026-04-21"`

  - `"thinking-token-count-2026-05-13"`

  - `"server-side-fallback-2026-06-01"`

  - `"server-side-fallback-2026-07-01"`

  - `"fallback-credit-2026-06-01"`

  - `"fallback-credit-2026-07-01"`

  - `"agent-memory-2026-07-22"`

  - `"mid-conversation-tool-changes-2026-07-01"`

  - `"compact-2026-01-12"`

  - `"computer-use-2025-11-24"`

  - `"mcp-tunnels-2026-06-22"`

  - `"structured-outputs-2025-11-13"`

  - `"task-budgets-2026-03-13"`

  - `"thinking-display-updates-2026-08-18"`

  - `"mid-conversation-output-config-2026-07-01"`

  - `"thinking-binding-controls-2026-08-01"`

  - `"mid-conversation-system-clear-at-2026-08-21"`

  - `"compact-2026-09-04"`

  - `"inline-tools-2026-09-15"`

  - `"mcp-client-2026-09-15"`

  - `"ce-plugins-2026-09-01"`

  - `"spend-limit-reads-2026-09-26"`

  - `"telemetry-destinations-2026-08-11"`

  - `"webhooks-2026-10-07"`

  - `"admin-user-sign-out-2026-10-08"`

  - `"message-threads-2026-08-12"`

  - `"analytics-usage-cost-2026-08-24"`

  - `"experimental-claude-tag-2026-10-21"`

  - `"admin-ip-allowlist-2026-10-22"`

  - `"ce-claude-code-managed-settings-2026-10-06"`

  - `"ce-connectors-2026-09-16"`

  - `"ce-project-tags-2026-10-09"`

  - `"efs-2026-10-01"`

  - `"google-managed-data-controls-2026-09-01"`

  - `"mcp-client-2026-11-21"`

  - `"platform-efs-attestation-2026-11-05"`

  - `"resumption-2026-10-08"`

  - `"thinking-display-titles-2026-12-01"`

  - `"user-profiles-billing-2026-10-01"`

## Body parameters

- `service_account_id: string`

  Tagged ID (`svac_...`) of the service account to add.

- `workspace_role: BetaNoBillingWorkspaceRole`

  Role to assign to the service account in this workspace. `workspace_billing` is not an allowed value, because service accounts cannot hold that role.

  - `"workspace_admin"`

  - `"workspace_developer"`

  - `"workspace_restricted_developer"`

  - `"workspace_user"`

## Returns

- `BetaServiceAccountWorkspaceMember object`

  - `type: "service_account_workspace_member"`

    default: `service_account_workspace_member`

  - `created_by_actor_id: string or null`

    Tagged ID (`user_...`/`svac_...`) of the actor who created this membership.

  - `implicit: boolean or null`

    True when this is the implicit default-workspace membership every service account has when no explicit membership exists. Implicit memberships have role `workspace_user` and cannot be removed.

  - `service_account_id: string`

    Tagged service account ID (`svac_...`).

  - `workspace_id: string`

    Tagged workspace ID (`wrkspc_...`).

  - `workspace_role: BetaWorkspaceRole`

    Role of the service account in this workspace. Service accounts cannot hold the `workspace_billing` role.

    - `"workspace_admin"`

    - `"workspace_billing"`

    - `"workspace_developer"`

    - `"workspace_restricted_developer"`

    - `"workspace_user"`

## Errors

Any method can also return the general [HTTP errors](https://platform.claude.com/docs/en/api/errors?sdk=http).

Each code below is the value of `error.details.error_code` in the response body.

- `sandbox_egress_restricted` (HTTP status 403)

  The request came from a Claude sandbox with restricted network access, which is not allowed to make this request. Send it from outside the sandbox, or from a sandbox with unrestricted network access.
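
A caller can branch on the HTTP status together with `error.details.error_code`. A minimal sketch follows: `describe_failure` and its messages are hypothetical, the sample body shows only the documented path to `error_code`, and the `sed` extraction assumes that key appears once in the body.

```bash
# Hypothetical helper: maps an HTTP status and response body to a next step.
# Usage: describe_failure HTTP_STATUS RESPONSE_BODY
describe_failure() {
  http_status=$1
  # Assumption: "error_code" appears at most once; empty when absent.
  error_code=$(printf '%s\n' "$2" | sed -n 's/.*"error_code": *"\([^"]*\)".*/\1/p')

  case "$http_status:$error_code" in
    403:sandbox_egress_restricted)
      echo "send from outside the sandbox or from an unrestricted sandbox" ;;
    400:*)
      # An archived workspace is one documented cause of a 400, not the only possible one.
      echo "check the request and whether the workspace is archived" ;;
    *)
      echo "see the general HTTP errors for status $http_status" ;;
  esac
}

# Illustrative body containing only the documented error_code path.
body='{"error": {"details": {"error_code": "sandbox_egress_restricted"}}}'
describe_failure 403 "$body"
# send from outside the sandbox or from an unrestricted sandbox
```

With curl, `-o` can write the body to a file while `-w '%{http_code}'` prints the status, which supplies both arguments.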

## Example

```bash
curl https://api.anthropic.com/v1/organizations/workspaces/$WORKSPACE_ID/service_accounts \
    -H 'Content-Type: application/json' \
    -H 'anthropic-version: 2026-10-21' \
    -H "Authorization: Bearer $ANTHROPIC_API_KEY" \
    -d '{
          "service_account_id": "svac_01SDCCSbTxrXDpWc1phhtcfK",
          "workspace_role": "workspace_admin"
        }'
```

### Response (200)

```json
{
  "created_by_actor_id": "created_by_actor_id",
  "implicit": true,
  "service_account_id": "service_account_id",
  "type": "service_account_workspace_member",
  "workspace_id": "workspace_id",
  "workspace_role": "workspace_admin"
}
```
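
Since an existing explicit role is replaced, the same request can be wrapped once and reused for role changes. The sketch below is one way to do that: `set_service_account_role` is a hypothetical function name, and `ANTHROPIC_API_KEY`, the variable from the example above, holds an OAuth access token with the `org:admin` scope.

```bash
# Hypothetical wrapper: adds the service account, or replaces its explicit role.
# Usage: set_service_account_role WORKSPACE_ID SERVICE_ACCOUNT_ID ROLE
# ANTHROPIC_API_KEY holds an org:admin OAuth access token.
set_service_account_role() {
  workspace_id=$1
  account_id=$2
  role=$3

  # -d makes curl send a POST; --fail exits nonzero on HTTP status 400 or above.
  curl -sS --fail \
    "https://api.anthropic.com/v1/organizations/workspaces/$workspace_id/service_accounts" \
    -H 'Content-Type: application/json' \
    -H 'anthropic-version: 2026-10-21' \
    -H "Authorization: Bearer ${ANTHROPIC_API_KEY:?set an org:admin OAuth token}" \
    -d "{\"service_account_id\": \"$account_id\", \"workspace_role\": \"$role\"}"
}
```

For example, `set_service_account_role "$WORKSPACE_ID" svac_01SDCCSbTxrXDpWc1phhtcfK workspace_user` would lower an existing `workspace_admin` member to `workspace_user`. Note that `--fail` suppresses the error body, so drop it when the `error_code` is needed.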