---
title: Create Session (Amazon Bedrock)
url: https://platform.claude.com/docs/en/api/beta/bedrock/sessions/create
---

# Create Session (Amazon Bedrock)

**POST** `/anthropic/v1/sessions`

Creates a session.

If the session has an `s3_mount` or `s3_object` resource, a request with `initial_events` tries to start the sandbox but does not wait for it, and the session is created even if the sandbox does not start. In such a session, `session.error` events report a failed mount or copy, or a `working_directory` that cannot be created, and can also report other causes. The session keeps the messages it accepted in `initial_events` even if the sandbox does not start, so do not send them again.

If the session has no S3 resource and no S3 skills folder, a request with `initial_events` can wait for the sandbox and fail if it does not start.
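
These startup rules can be sketched as a small client-side classifier. This is a minimal sketch, assuming that resources and skills folders are available as lists of objects with a `type` field. The function name and its return values are hypothetical and are not part of the API.

```python
# Resource types that make the create request return without waiting.
S3_RESOURCE_TYPES = {"s3_mount", "s3_object"}


def sandbox_start_behavior(resources: list, skills: list) -> str:
    """Hypothetical helper: classify a create request that has `initial_events`.

    Assumption: each entry is a dict with a "type" key.
    """
    if any(r.get("type") in S3_RESOURCE_TYPES for r in resources):
        # The session is created even if the sandbox does not start.
        # Watch `session.error` events and do not resend `initial_events`.
        return "no_wait"
    if not any(s.get("type") == "s3_mount" for s in skills):
        # No S3 resource and no S3 skills folder: the request itself can fail.
        return "may_wait"
    # An S3 skills folder without an S3 resource is not described by the rules.
    return "unspecified"
```

The sketch returns `"unspecified"` for a session that has an S3 skills folder but no S3 resource, because the rules do not state what happens in that case.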

## Headers

- `"anthropic-version": optional string`

  The version of the Claude API you want to use.

  Read more about [versioning and our version history](https://platform.claude.com/docs/en/api/versioning?sdk=http).

- `"anthropic-beta": optional array of AnthropicBeta`

  This endpoint is in beta: requests must send `managed-agents-2026-04-01` in this header.

  - `string`

  - `"computer-use-2024-10-22"`

  - `"computer-use-2025-01-24"`

  - `"output-128k-2025-02-19"`

  - `"mcp-client-2025-04-04"`

  - `"mcp-client-2025-11-20"`

  - `"dev-full-thinking-2025-05-14"`

  - `"interleaved-thinking-2025-05-14"`

  - `"code-execution-2025-05-22"`

  - `"context-1m-2025-08-07"`

  - `"context-management-2025-06-27"`

  - `"model-context-window-exceeded-2025-08-26"`

  - `"fast-mode-2026-02-01"`

  - `"output-300k-2026-03-24"`

  - `"user-profiles-2026-03-24"`

  - `"user-profiles-2026-08-18"`

  - `"user-profiles-2026-09-04"`

  - `"advisor-tool-2026-03-01"`

  - `"managed-agents-2026-04-01"`

  - `"dreaming-2026-04-21"`

  - `"thinking-token-count-2026-05-13"`

  - `"server-side-fallback-2026-06-01"`

  - `"server-side-fallback-2026-07-01"`

  - `"fallback-credit-2026-06-01"`

  - `"fallback-credit-2026-07-01"`

  - `"agent-memory-2026-07-22"`

  - `"mid-conversation-tool-changes-2026-07-01"`

  - `"compact-2026-01-12"`

  - `"computer-use-2025-11-24"`

  - `"mcp-tunnels-2026-06-22"`

  - `"structured-outputs-2025-11-13"`

  - `"task-budgets-2026-03-13"`

  - `"thinking-display-updates-2026-08-18"`

  - `"mid-conversation-output-config-2026-07-01"`

  - `"thinking-binding-controls-2026-08-01"`

  - `"mid-conversation-system-clear-at-2026-08-21"`

  - `"compact-2026-09-04"`

  - `"inline-tools-2026-09-15"`

  - `"mcp-client-2026-09-15"`

  - `"ce-plugins-2026-09-01"`

  - `"spend-limit-reads-2026-09-26"`

  - `"telemetry-destinations-2026-08-11"`

  - `"webhooks-2026-10-07"`

  - `"admin-user-sign-out-2026-10-08"`

  - `"message-threads-2026-08-12"`

  - `"analytics-usage-cost-2026-08-24"`

  - `"experimental-claude-tag-2026-10-21"`

  - `"admin-ip-allowlist-2026-10-22"`

  - `"ce-claude-code-managed-settings-2026-10-06"`

  - `"ce-connectors-2026-09-16"`

  - `"ce-project-tags-2026-10-09"`

  - `"efs-2026-10-01"`

  - `"google-managed-data-controls-2026-09-01"`

  - `"mcp-client-2026-11-21"`

  - `"platform-efs-attestation-2026-11-05"`

  - `"resumption-2026-10-08"`

  - `"thinking-display-titles-2026-12-01"`

  - `"user-profiles-billing-2026-10-01"`
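
The following minimal sketch builds (but does not send) a request with these headers, so that the required beta value is always present. The base URL, the agent ID, and the helper name are hypothetical. It uses API version `2026-10-21` and sends multiple betas in one header, separated by commas. Authentication is left out.

```python
import json
import urllib.request

REQUIRED_BETA = "managed-agents-2026-04-01"
BASE_URL = "https://bedrock.example.com"  # Hypothetical placeholder host.


def build_create_session_request(body: dict, extra_betas=()) -> urllib.request.Request:
    """Hypothetical helper: build an unauthenticated POST request object."""
    # dict.fromkeys removes duplicates while keeping the required beta first.
    betas = list(dict.fromkeys([REQUIRED_BETA, *extra_betas]))
    return urllib.request.Request(
        BASE_URL + "/anthropic/v1/sessions",
        data=json.dumps(body).encode("utf-8"),
        headers={
            "content-type": "application/json",
            "anthropic-version": "2026-10-21",
            "anthropic-beta": ",".join(betas),  # Beta names separated by commas.
        },
        method="POST",
    )


# "agent_example" is a hypothetical ID; other body parameters are left out.
request = build_create_session_request({"agent": "agent_example"})
```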

## Body parameters
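
The `agent` parameter takes three shapes, and its override fields treat an omitted value differently from a cleared one. This minimal sketch shows the shapes and one way to keep "omit" distinct from null. The agent ID, the `OMIT` sentinel, and the helper function are hypothetical.

```python
import json

OMIT = object()  # Hypothetical sentinel meaning "leave this field out".


def agent_with_overrides(agent_id, *, model=OMIT, system=OMIT,
                         mcp_servers=OMIT, skills=OMIT, tools=OMIT):
    """Hypothetical helper: build an `agent_with_overrides` object."""
    fields = {
        "model": model,
        "system": system,
        "mcp_servers": mcp_servers,
        "skills": skills,
        "tools": tools,
    }
    agent = {"type": "agent_with_overrides", "id": agent_id}
    # Omitted fields keep the agent's value; None is kept and serializes to null.
    agent.update({k: v for k, v in fields.items() if v is not OMIT})
    return agent


# "agent_example" is a hypothetical agent ID.
latest = "agent_example"  # Pins the latest version for the session.
pinned = {"type": "agent", "id": "agent_example", "version": 3}
overridden = agent_with_overrides("agent_example", system=None, skills=[])

print(json.dumps(overridden))
```

Here `system=None` clears the system prompt and `skills=[]` clears the skills folders, while `model`, `mcp_servers`, and `tools` keep the agent's values because they are absent from the object.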

- `agent: string or BetaManagedAgentsAgentParams or BetaManagedAgentsBedrockAgentWithOverridesParams`

  Agent identifier. Accepts the `agent` ID string, which pins the latest version for the session, or an `agent` object with both id and version specified.

  - `string`

  - `BetaManagedAgentsAgentParams object`

    Specification for an agent. Provide a specific `version`, or use the short form `agent="agent_id"` for the most recent version.

    - `type: "agent"`

    - `id: string`

      The `agent` ID.

      minLength: 1, maxLength: 128

    - `version: optional number`

      The specific `agent` version to use. Omit to use the latest version. Must be at least 1 if specified.

      format: int32

  - `BetaManagedAgentsBedrockAgentWithOverridesParams object`

    Reference to an `agent` plus optional configuration overrides. Each provided field replaces the agent's value for this session; the agent resource is unchanged.

    - `type: "agent_with_overrides"`

    - `id: string`

      The `agent` ID.

    - `mcp_servers: optional array of BetaManagedAgentsGatewayMCPServerParams or null`

      Replacement MCP server list. Full replacement: the provided array becomes the MCP servers. Send an empty array or null to clear; omit to preserve the agent's servers. Maximum 20.

      - `BetaManagedAgentsAWSAgentCoreGatewayMCPServerParams object`

        MCP server connection through an Amazon Bedrock AgentCore gateway.

        - `type: "aws_agentcore_gateway"`

        - `gateway_arn: string`

          ARN of the gateway. Each of an agent's servers must name a different gateway.

          minLength: 1, maxLength: 2048, pattern: ^arn:aws:bedrock-agentcore:[a-z]{2}(-[a-z]+)+-[0-9]:[0-9]{12}:gateway/([0-9a-z]-?){1,48}-[0-9a-z]{10}$

        - `name: string`

          Unique name for this server, referenced by `mcp_toolset` configurations. 1-255 characters.

          minLength: 1, maxLength: 255

    - `model: optional string or BetaManagedAgentsBedrockModelConfigParams`

      Replacement model. Amazon Bedrock takes an inference profile ID, such as `us.anthropic.claude-sonnet-5-5`, sent either as a string or as `id` in an object. The ID's prefix, such as `us.`, `eu.`, or `global.`, determines where the model runs. Amazon Bedrock rejects the following with a 400 error: a Claude model name (`claude-sonnet-5-5`), an ID with no geography prefix (`anthropic.claude-sonnet-5-5`), and an inference profile ARN. Omit to use the agent's model.

      - `string`

      - `BetaManagedAgentsBedrockModelConfigParams object`

        An object that provides additional control over how the model is used.

        - `id: string`

          The inference profile ID of the model, such as `us.anthropic.claude-sonnet-5-5`.

          minLength: 1, maxLength: 256

        - `effort: optional "low" or "medium" or "high" or 2 more or BetaManagedAgentsEffortLow or BetaManagedAgentsEffortMedium or 3 more or null`

          How hard Claude works on each inference call. Accepts a bare level string (`"high"`) or `{"type": "high"}`. When omitted, the model's default level applies, if the model has one. An agent update that omits it and sends the stored model ID keeps the stored level, if the model still accepts that level.

          - `"low"`

            Low effort. Favors latency over reasoning depth.

          - `"medium"`

            Medium effort. Balances latency and reasoning depth.

          - `"high"`

            High effort. Favors reasoning depth.

          - `"xhigh"`

            Extra-high effort. Not all models accept this level.

          - `"max"`

            Maximum effort. Favors reasoning depth over latency.

          - `BetaManagedAgentsEffortLow object`

            Low effort. Favors latency over reasoning depth.

            - `type: "low"`

          - `BetaManagedAgentsEffortMedium object`

            Medium effort. Balances latency and reasoning depth.

            - `type: "medium"`

          - `BetaManagedAgentsEffortHigh object`

            High effort. Favors reasoning depth.

            - `type: "high"`

          - `BetaManagedAgentsEffortXHigh object`

            Extra-high effort. Not all models accept this level.

            - `type: "xhigh"`

          - `BetaManagedAgentsEffortMax object`

            Maximum effort. Favors reasoning depth over latency.

            - `type: "max"`

    - `skills: optional array of BetaManagedAgentsSandboxSkillParams or null`

      Replacement list of skills folders. Full replacement: the provided array becomes the skills. Send an empty array or null to clear; omit to preserve the agent's skills. Maximum 20.

      - `BetaManagedAgentsSandboxPathSkillParams object`

        A folder in the session's sandbox that contains skills. The session's agent must have the `read` tool enabled.

        - `type: "sandbox_path"`

        - `path: string`

          Absolute path of the folder. Up to 1024 printable ASCII characters, with no ".." segment and no template variable. Must not be `/mnt/memory` or anything under it, because sessions write there.

          minLength: 1, maxLength: 1024, pattern: ^/[\x20-\x7E]*$

      - `BetaManagedAgentsS3MountSkillParams object`

        An S3 folder that contains skills. It is mounted read-only at `mount_path` each time the session's sandbox starts. If S3 folders and files are not turned on for your account, any request that includes this entry fails with a 400 error; ask your AWS contact.

        The session's `environment_id` must name an AgentCore Runtime on platform version V2, or an endpoint of one, and that runtime's image must be able to mount S3 folders (the Claude Managed Agents for Amazon Bedrock guide shows how to build one). Otherwise, either the create-session request fails with a 400 error or every start of the sandbox fails with `s3_mount_error`.

        The session's agent must have the `read` tool enabled. The sandbox's execution role, which is not the role in `execution_identity`, must be able to list and read the folder.

        - `type: "s3_mount"`

        - `mount_path: string`

          Where the folder is mounted in the sandbox: a path under `/mnt/` made of letters, digits, `.`, `_`, `-`, and `/`, with no empty, ".", or ".." segment and no trailing `/`. Up to 1024 characters, and up to 255 characters in each segment. A segment is the text between two `/` characters, or the text after the last `/`. Must not be `/mnt/workspace`, `/mnt/memory`, or anything under either.

          maxLength: 1024, pattern: ^/mnt(/[A-Za-z0-9._-]+)+$

        - `region: string`

          AWS Region of the bucket, such as `us-east-1`.

          minLength: 1, maxLength: 32, pattern: ^[a-z]{2}(-[a-z]+)+-[0-9]+$

        - `s3_uri: string`

          The S3 folder, as `s3://bucket/folder/` with one or more folder names. Up to 1024 characters, counted after any `{session_id}` is filled in. The bucket must be a general purpose bucket. Use the bucket's name, not an access point alias. A folder name can be the template variable `{session_id}`. Send it literally: the service replaces it with each session's own ID when that session is created.

          maxLength: 1024, pattern: ^s3://[a-z0-9][a-z0-9.-]{1,61}[a-z0-9](/(\{session_id\}|[A-Za-z0-9][A-Za-z0-9._-]{0,254}))+/?$

    - `system: optional string or null`

      Replacement system prompt. Up to 100,000 characters. Set to null to clear the agent's system prompt; omit to preserve it.

      maxLength: 100000

    - `tools: optional array of BetaManagedAgentsBedrockAgentToolParams or null`

      Replacement tool list. Full replacement: the provided array becomes the tool configuration. Send an empty array or null to clear; omit to preserve the agent's tools. Maximum 256. `web_fetch` and `web_search` are not supported on Amazon Bedrock: a `configs` entry that names either fails with a 400 error.

      - `BetaManagedAgentsAgentToolset20260401Params object`

        Configuration for built-in agent tools. Use this to enable or disable groups of tools available to the agent.

        - `type: "agent_toolset_20260401"`

        - `configs: optional array of BetaManagedAgentsAgentToolConfigParams`

          Per-tool configuration overrides.

          - `BetaManagedAgentsBashToolConfigParams object`

            Configuration override for the bash tool.

            - `type: optional "bash"`

            - `name: "bash"`

              Must be "bash".

            - `enabled: optional boolean or null`

              Whether this tool is enabled and available to Claude. Overrides the `default_config` setting.

            - `permission_policy: optional BetaManagedAgentsAlwaysAllowPolicy or BetaManagedAgentsAlwaysAskPolicy or BetaManagedAgentsAutoPolicy or null`

              Permission policy for this tool. Controls whether tool calls are auto-approved or require confirmation.

              - `BetaManagedAgentsAlwaysAllowPolicy object`

                Tool calls are automatically approved without user confirmation.

                - `type: "always_allow"`

              - `BetaManagedAgentsAlwaysAskPolicy object`

                Tool calls require user confirmation before execution.

                - `type: "always_ask"`

              - `BetaManagedAgentsAutoPolicy object`

                The server decides each tool call individually. Based on the tool, its input, and the session content so far, it allows calls it judges safe and denies calls it judges high-risk. If the server cannot reach a judgment, the call evaluates to ask or, for some causes, to deny (for example, when the organization is out of credits or has reached a spend limit).

                - `type: "auto"`

          - `BetaManagedAgentsEditToolConfigParams object`

            Configuration override for the edit tool.

            - `type: optional "edit"`

            - `name: "edit"`

              Must be "edit".

            - `enabled: optional boolean or null`

              Whether this tool is enabled and available to Claude. Overrides the `default_config` setting.

            - `permission_policy: optional BetaManagedAgentsAlwaysAllowPolicy or BetaManagedAgentsAlwaysAskPolicy or BetaManagedAgentsAutoPolicy or null`

              Permission policy for this tool. Controls whether tool calls are auto-approved or require confirmation.

              - `BetaManagedAgentsAlwaysAllowPolicy object`

                Tool calls are automatically approved without user confirmation.

              - `BetaManagedAgentsAlwaysAskPolicy object`

                Tool calls require user confirmation before execution.

              - `BetaManagedAgentsAutoPolicy object`

                The server decides each tool call individually. Based on the tool, its input, and the session content so far, it allows calls it judges safe and denies calls it judges high-risk. If the server cannot reach a judgment, the call evaluates to ask or, for some causes, to deny (for example, when the organization is out of credits or has reached a spend limit).

          - `BetaManagedAgentsReadToolConfigParams object`

            Configuration override for the read tool.

            - `type: optional "read"`

            - `name: "read"`

              Must be "read".

            - `enabled: optional boolean or null`

              Whether this tool is enabled and available to Claude. Overrides the `default_config` setting.

            - `permission_policy: optional BetaManagedAgentsAlwaysAllowPolicy or BetaManagedAgentsAlwaysAskPolicy or BetaManagedAgentsAutoPolicy or null`

              Permission policy for this tool. Controls whether tool calls are auto-approved or require confirmation.

              - `BetaManagedAgentsAlwaysAllowPolicy object`

                Tool calls are automatically approved without user confirmation.

              - `BetaManagedAgentsAlwaysAskPolicy object`

                Tool calls require user confirmation before execution.

              - `BetaManagedAgentsAutoPolicy object`

                The server decides each tool call individually. Based on the tool, its input, and the session content so far, it allows calls it judges safe and denies calls it judges high-risk. If the server cannot reach a judgment, the call evaluates to ask or, for some causes, to deny (for example, when the organization is out of credits or has reached a spend limit).

          - `BetaManagedAgentsWriteToolConfigParams object`

            Configuration override for the write tool.

            - `type: optional "write"`

            - `name: "write"`

              Must be "write".

            - `enabled: optional boolean or null`

              Whether this tool is enabled and available to Claude. Overrides the `default_config` setting.

            - `permission_policy: optional BetaManagedAgentsAlwaysAllowPolicy or BetaManagedAgentsAlwaysAskPolicy or BetaManagedAgentsAutoPolicy or null`

              Permission policy for this tool. Controls whether tool calls are auto-approved or require confirmation.

              - `BetaManagedAgentsAlwaysAllowPolicy object`

                Tool calls are automatically approved without user confirmation.

              - `BetaManagedAgentsAlwaysAskPolicy object`

                Tool calls require user confirmation before execution.

              - `BetaManagedAgentsAutoPolicy object`

                The server decides each tool call individually. Based on the tool, its input, and the session content so far, it allows calls it judges safe and denies calls it judges high-risk. If the server cannot reach a judgment, the call evaluates to ask or, for some causes, to deny (for example, when the organization is out of credits or has reached a spend limit).

          - `BetaManagedAgentsGlobToolConfigParams object`

            Configuration override for the glob tool.

            - `type: optional "glob"`

            - `name: "glob"`

              Must be "glob".

            - `enabled: optional boolean or null`

              Whether this tool is enabled and available to Claude. Overrides the `default_config` setting.

            - `permission_policy: optional BetaManagedAgentsAlwaysAllowPolicy or BetaManagedAgentsAlwaysAskPolicy or BetaManagedAgentsAutoPolicy or null`

              Permission policy for this tool. Controls whether tool calls are auto-approved or require confirmation.

              - `BetaManagedAgentsAlwaysAllowPolicy object`

                Tool calls are automatically approved without user confirmation.

              - `BetaManagedAgentsAlwaysAskPolicy object`

                Tool calls require user confirmation before execution.

              - `BetaManagedAgentsAutoPolicy object`

                The server decides each tool call individually. Based on the tool, its input, and the session content so far, it allows calls it judges safe and denies calls it judges high-risk. If the server cannot reach a judgment, the call evaluates to ask or, for some causes, to deny (for example, when the organization is out of credits or has reached a spend limit).

          - `BetaManagedAgentsGrepToolConfigParams object`

            Configuration override for the grep tool.

            - `type: optional "grep"`

            - `name: "grep"`

              Must be "grep".

            - `enabled: optional boolean or null`

              Whether this tool is enabled and available to Claude. Overrides the `default_config` setting.

            - `permission_policy: optional BetaManagedAgentsAlwaysAllowPolicy or BetaManagedAgentsAlwaysAskPolicy or BetaManagedAgentsAutoPolicy or null`

              Permission policy for this tool. Controls whether tool calls are auto-approved or require confirmation.

              - `BetaManagedAgentsAlwaysAllowPolicy object`

                Tool calls are automatically approved without user confirmation.

              - `BetaManagedAgentsAlwaysAskPolicy object`

                Tool calls require user confirmation before execution.

              - `BetaManagedAgentsAutoPolicy object`

                The server decides each tool call individually. Based on the tool, its input, and the session content so far, it allows calls it judges safe and denies calls it judges high-risk. If the server cannot reach a judgment, the call evaluates to ask or, for some causes, to deny (for example, when the organization is out of credits or has reached a spend limit).

          - `BetaManagedAgentsWebFetchToolConfigParams object`

            Configuration override for the web_fetch tool.

            - `type: optional "web_fetch"`

            - `name: "web_fetch"`

              Must be "web_fetch".

            - `allowed_domains: optional array of string`

              Only fetch URLs whose host is one of these domains or a subdomain of one. Each entry is a plain hostname like "docs.example.com" (no scheme, port, or path). At most 64 entries; an empty list is rejected (omit the field instead). Cannot be combined with `blocked_domains`.

            - `blocked_domains: optional array of string`

              Never fetch URLs whose host is one of these domains or a subdomain of one. Each entry is a plain hostname like "ads.example.com" (no scheme, port, or path). At most 64 entries; an empty list is rejected (omit the field instead). Cannot be combined with `allowed_domains`.

            - `enabled: optional boolean or null`

              Whether this tool is enabled and available to Claude. Overrides the `default_config` setting.

            - `max_content_tokens: optional number or null`

              Maximum number of tokens of fetched text content to include in context per call. Does not apply to binary content such as PDFs.

              format: int32

            - `permission_policy: optional BetaManagedAgentsAlwaysAllowPolicy or BetaManagedAgentsAlwaysAskPolicy or BetaManagedAgentsAutoPolicy or null`

              Permission policy for this tool. Controls whether tool calls are auto-approved or require confirmation.

              - `BetaManagedAgentsAlwaysAllowPolicy object`

                Tool calls are automatically approved without user confirmation.

              - `BetaManagedAgentsAlwaysAskPolicy object`

                Tool calls require user confirmation before execution.

              - `BetaManagedAgentsAutoPolicy object`

                The server decides each tool call individually. Based on the tool, its input, and the session content so far, it allows calls it judges safe and denies calls it judges high-risk. If the server cannot reach a judgment, the call evaluates to ask or, for some causes, to deny (for example, when the organization is out of credits or has reached a spend limit).

            - `url_sources: optional BetaManagedAgentsWebFetchURLSourcesParams or null`

              Which sources contribute URLs the tool may fetch. Omit to allow every source.

              - `client_tool_results: optional BetaManagedAgentsWebFetchURLSourceToolFilterParams or null`

                Which custom tools' results contribute URLs that may be fetched: "all" (the default), "none", an "only" list, or an "except" list. Each name in a list must be a custom tool in the same `tools` array.

                - `BetaManagedAgentsWebFetchURLSourceShorthand = "all" or "none"`

                  String form of a `url_sources` value that has no field other than its type: "all" means `{"type": "all"}` and "none" means `{"type": "none"}`.

                  - `"all"`

                  - `"none"`

                - `BetaManagedAgentsWebFetchURLSourceToolFilter = BetaManagedAgentsWebFetchURLSourceAll or BetaManagedAgentsWebFetchURLSourceNone or BetaManagedAgentsWebFetchURLSourceOnly or BetaManagedAgentsWebFetchURLSourceExcept`

                  Which tools' results contribute URLs that may be fetched.

                  - `BetaManagedAgentsWebFetchURLSourceAll object`

                    Every URL from this source may be fetched. This is the default.

                    - `type: "all"`

                  - `BetaManagedAgentsWebFetchURLSourceNone object`

                    This source contributes no URLs that may be fetched.

                    - `type: "none"`

                  - `BetaManagedAgentsWebFetchURLSourceOnly object`

                    Only the named tools' results contribute URLs that may be fetched.

                    - `type: "only"`

                    - `tools: array of BetaManagedAgentsWebFetchURLSourceToolReference`

                      The tools whose results contribute. Between 1 and 128 entries, each with a different name. An empty list is rejected; use "none" to exclude every tool's results.

                      - `type: "tool_reference"`

                        Must be "tool_reference".

                      - `name: string`

                        Name of the tool. Matched exactly and case-sensitively.

                        minLength: 1, maxLength: 128

                  - `BetaManagedAgentsWebFetchURLSourceExcept object`

                    Every tool's results contribute URLs that may be fetched, except the named tools' results.

                    - `type: "except"`

                    - `tools: array of BetaManagedAgentsWebFetchURLSourceToolReference`

                      The tools whose results do not contribute. Between 1 and 128 entries, each with a different name. An empty list is rejected; use "all" to include every tool's results.

                      - `type: "tool_reference"`

                        Must be "tool_reference".

                      - `name: string`

                        Name of the tool. Matched exactly and case-sensitively.

                        minLength: 1, maxLength: 128

              - `server_tool_results: optional BetaManagedAgentsWebFetchURLSourceToolFilterParams or null`

                Which of the `web_search` and `web_fetch` tools' results contribute URLs that may be fetched: "all" (the default), "none", an "only" list, or an "except" list. Each name in a list must be "web_search" or "web_fetch".

              - `user_input: optional BetaManagedAgentsWebFetchURLSourceUserInputParams or null`

                Whether URLs in the text of user messages may be fetched: "all" (the default) or "none".

                - `BetaManagedAgentsWebFetchURLSourceShorthand = "all" or "none"`

                  String form of a `url_sources` value that has no field other than its type: "all" means `{"type": "all"}` and "none" means `{"type": "none"}`.

                - `BetaManagedAgentsWebFetchURLSourceUserInput = BetaManagedAgentsWebFetchURLSourceAll or BetaManagedAgentsWebFetchURLSourceNone`

                  Whether URLs in the text of user messages may be fetched.

                  - `BetaManagedAgentsWebFetchURLSourceAll object`

                    Every URL from this source may be fetched. This is the default.

                  - `BetaManagedAgentsWebFetchURLSourceNone object`

                    This source contributes no URLs that may be fetched.

          - `BetaManagedAgentsWebSearchToolConfigParams object`

            Configuration override for the web_search tool.

            - `type: optional "web_search"`

            - `name: "web_search"`

              Must be "web_search".

            - `allowed_domains: optional array of string`

              Only return search results whose host is one of these domains or a subdomain of one. Each entry is a plain hostname like "docs.example.com" (no scheme or port; an optional path suffix is accepted). At most 64 entries; an empty list is rejected (omit the field instead). Cannot be combined with `blocked_domains`.

            - `blocked_domains: optional array of string`

              Never return search results whose host is one of these domains or a subdomain of one. Each entry is a plain hostname like "ads.example.com" (no scheme or port; an optional path suffix is accepted). At most 64 entries; an empty list is rejected (omit the field instead). Cannot be combined with `allowed_domains`.

            - `enabled: optional boolean or null`

              Whether this tool is enabled and available to Claude. Overrides the `default_config` setting.

            - `permission_policy: optional BetaManagedAgentsAlwaysAllowPolicy or BetaManagedAgentsAlwaysAskPolicy or BetaManagedAgentsAutoPolicy or null`

              Permission policy for this tool. Controls whether tool calls are auto-approved or require confirmation.

              - `BetaManagedAgentsAlwaysAllowPolicy object`

                Tool calls are automatically approved without user confirmation.

              - `BetaManagedAgentsAlwaysAskPolicy object`

                Tool calls require user confirmation before execution.

              - `BetaManagedAgentsAutoPolicy object`

                The server decides each tool call individually. Based on the tool, its input, and the session content so far, it allows calls it judges safe and denies calls it judges high-risk. If the server cannot reach a judgment, the call evaluates to ask or, for some causes, to deny (for example, when the organization is out of credits or has reached a spend limit).

            - `user_location: optional BetaManagedAgentsUserLocation or null`

              Approximate user location for search result localization.

              - `type: "approximate"`

                Location precision. Only "approximate" is supported.

              - `city: optional string or null`

                City name.

                minLength: 1, maxLength: 255

              - `country: optional string or null`

                Two-letter ISO 3166-1 country code, uppercase.

                pattern: ^[A-Z]{2}$

              - `region: optional string or null`

                Region or state name.

                minLength: 1, maxLength: 255

              - `timezone: optional string or null`

                IANA timezone identifier, e.g. "America/Los_Angeles".

                minLength: 1, maxLength: 255

        - `default_config: optional BetaManagedAgentsAgentToolsetDefaultConfigParams or null`

          Default configuration applied to all tools in this set.

          - `enabled: optional boolean or null`

            Whether tools are enabled and available to Claude by default. Defaults to true if not specified.

          - `permission_policy: optional BetaManagedAgentsAlwaysAllowPolicy or BetaManagedAgentsAlwaysAskPolicy or BetaManagedAgentsAutoPolicy or null`

            Default permission policy for tools. Controls whether tool calls are auto-approved or require confirmation.

            - `BetaManagedAgentsAlwaysAllowPolicy object`

              Tool calls are automatically approved without user confirmation.

            - `BetaManagedAgentsAlwaysAskPolicy object`

              Tool calls require user confirmation before execution.

            - `BetaManagedAgentsAutoPolicy object`

              The server decides each tool call individually. Based on the tool, its input, and the session content so far, it allows calls it judges safe and denies calls it judges high-risk. If the server cannot reach a judgment, the call evaluates to ask or, for some causes, to deny (for example, when the organization is out of credits or has reached a spend limit).

      - `BetaManagedAgentsMCPToolsetParams object`

        Configuration for tools from an MCP server defined in `mcp_servers`.

        - `type: "mcp_toolset"`

        - `mcp_server_name: string`

          Name of the MCP server. Must match a server name from the `mcp_servers` array. 1-255 characters.

          minLength: 1, maxLength: 255

        - `configs: optional array of BetaManagedAgentsMCPToolConfigParams`

          Per-tool configuration overrides.

          - `name: string`

            Name of the MCP tool to configure. 1-128 characters.

            minLength: 1, maxLength: 128

          - `enabled: optional boolean or null`

            Whether this tool is enabled. Overrides the `default_config` setting.

          - `permission_policy: optional BetaManagedAgentsAlwaysAllowPolicy or BetaManagedAgentsAlwaysAskPolicy or BetaManagedAgentsAutoPolicy or null`

            Permission policy for this tool. Overrides the `default_config` setting.

            - `BetaManagedAgentsAlwaysAllowPolicy object`

              Tool calls are automatically approved without user confirmation.

            - `BetaManagedAgentsAlwaysAskPolicy object`

              Tool calls require user confirmation before execution.

            - `BetaManagedAgentsAutoPolicy object`

              The server evaluates each tool call individually, based on the tool, its input, and the session content so far. A call judged safe evaluates to allow, and a call judged high-risk evaluates to deny. If the server cannot reach a judgment, the call evaluates to ask or, for some causes, to deny (for example, when the organization is out of credits or has reached a spend limit).

        - `default_config: optional BetaManagedAgentsMCPToolsetDefaultConfigParams or null`

          Default configuration for all tools from this server.

          - `enabled: optional boolean or null`

            Whether tools are enabled by default. Defaults to true if not specified.

          - `permission_policy: optional BetaManagedAgentsAlwaysAllowPolicy or BetaManagedAgentsAlwaysAskPolicy or BetaManagedAgentsAutoPolicy or null`

            Default permission policy for tools from this server.

            - `BetaManagedAgentsAlwaysAllowPolicy object`

              Tool calls are automatically approved without user confirmation.

            - `BetaManagedAgentsAlwaysAskPolicy object`

              Tool calls require user confirmation before execution.

            - `BetaManagedAgentsAutoPolicy object`

              The server evaluates each tool call individually, based on the tool, its input, and the session content so far. A call judged safe evaluates to allow, and a call judged high-risk evaluates to deny. If the server cannot reach a judgment, the call evaluates to ask or, for some causes, to deny (for example, when the organization is out of credits or has reached a spend limit).

      - `BetaManagedAgentsCustomToolParams object`

        A custom tool that the API client, not the agent, runs. Calls reach the client as `agent.custom_tool_use` events, and each event tells the client what to do next. The tool's `permission_policy` sets how the server decides each call: it allows the call (`always_allow`), asks for a `user.tool_confirmation` first (`always_ask`), or judges each call and can allow it, ask for confirmation, or refuse it (`auto`).

        - `type: "custom"`

        - `description: string`

          Description of what the tool does, shown to the agent to help it decide when to use the tool.

          minLength: 1

        - `input_schema: BetaManagedAgentsCustomToolInputSchema`

          JSON Schema defining the expected input parameters for the tool.

          - `type: "object"`

          - `properties: optional map[unknown] or null`

          - `required: optional array of string or null`

        - `name: string`

          Unique name for the tool. 1-128 characters; letters, digits, underscores, and hyphens.

          minLength: 1, maxLength: 128, pattern: ^[a-zA-Z0-9_-]{1,128}$

        - `permission_policy: optional BetaManagedAgentsAlwaysAllowPolicy or BetaManagedAgentsAlwaysAskPolicy or BetaManagedAgentsAutoPolicy or null`

          Permission policy for this tool, evaluated by the server for each call. Defaults to `always_allow`. The decision is in `evaluated_permission` on the call's `agent.custom_tool_use` event.

          On allow, the client runs the tool and sends `user.custom_tool_result`.

          On ask, the client first answers with `user.tool_confirmation` naming the event ID. If it allowed the call, it then runs the tool and sends `user.custom_tool_result` for the same ID.

          On deny, the client does not run the tool: the server closes the call with an error result itself, any result the client sends for that ID has no effect, and the agent continues.

          - `BetaManagedAgentsAlwaysAllowPolicy object`

            Tool calls are automatically approved without user confirmation.

          - `BetaManagedAgentsAlwaysAskPolicy object`

            Tool calls require user confirmation before execution.

          - `BetaManagedAgentsAutoPolicy object`

            The server evaluates each tool call individually, based on the tool, its input, and the session content so far. A call judged safe evaluates to allow, and a call judged high-risk evaluates to deny. If the server cannot reach a judgment, the call evaluates to ask or, for some causes, to deny (for example, when the organization is out of credits or has reached a spend limit).

      - `BetaManagedAgentsMemoryToolset20261030Params object`

        Gives an agent the memory tools, through which it reads and writes the memory stores attached to its session. An entry with `type` alone enables every memory tool with `always_allow`.

        A thread is offered a memory tool only if its own agent's entry enables it and the session has a `memory_store` resource. A tool that writes also needs a store attached with `read_write` access.

        - `type: "memory_toolset_20261030"`

        - `configs: optional array of BetaManagedAgentsMemoryToolConfigParams or null`

          Per-tool configuration overrides. Null is treated as an empty array.

          - `type: optional BetaManagedAgentsMemoryToolName`

            Optional. Must equal `name`.

            - `"memory_list"`

            - `"memory_read"`

            - `"memory_search"`

            - `"memory_write"`

            - `"memory_str_replace"`

            - `"memory_append"`

            - `"memory_delete"`

          - `name: BetaManagedAgentsMemoryToolName`

            The memory tool this entry configures. At most one entry per tool.

          - `enabled: optional boolean or null`

            Whether this tool is enabled and available to Claude. Overrides the `default_config` setting.

          - `permission_policy: optional BetaManagedAgentsAlwaysAllowPolicy or BetaManagedAgentsAlwaysAskPolicy or BetaManagedAgentsAutoPolicy or null`

            Permission policy for this tool. Overrides the `default_config` setting.

            - `BetaManagedAgentsAlwaysAllowPolicy object`

              Tool calls are automatically approved without user confirmation.

            - `BetaManagedAgentsAlwaysAskPolicy object`

              Tool calls require user confirmation before execution.

            - `BetaManagedAgentsAutoPolicy object`

              The server evaluates each tool call individually, based on the tool, its input, and the session content so far. A call judged safe evaluates to allow, and a call judged high-risk evaluates to deny. If the server cannot reach a judgment, the call evaluates to ask or, for some causes, to deny (for example, when the organization is out of credits or has reached a spend limit).

        - `default_config: optional BetaManagedAgentsAgentToolsetDefaultConfigParams or null`

          Default configuration applied to all tools in this set. Defaults: `enabled` true, `permission_policy` `always_allow`.

    - `version: optional number or null`

      The specific `agent` version to use. Omit, or send null, to use the latest version.

      format: int32
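
The tool entries and the client-side flow for custom tools can be sketched together. This is a minimal sketch under several assumptions: the server name `docs`, the tool names `delete_page` and `lookup_order`, and all callbacks are hypothetical; request policies are assumed to use the same `{"type": ...}` shape as response policies; and the event is assumed to carry an `id` and an `evaluated_permission` of `"allow"`, `"ask"`, or `"deny"`.

```python
from typing import Any, Callable, Dict

Event = Dict[str, Any]

# Hypothetical tool entries. "docs", "delete_page" and "lookup_order" are made up.
tools = [
    {
        "type": "mcp_toolset",
        "mcp_server_name": "docs",  # must match a name in mcp_servers
        "default_config": {"permission_policy": {"type": "auto"}},
        # A per-tool entry overrides default_config for that tool.
        "configs": [{"name": "delete_page", "enabled": False}],
    },
    {
        "type": "custom",
        "name": "lookup_order",
        "description": "Look up an order by its ID.",
        "input_schema": {
            "type": "object",
            "properties": {"order_id": {"type": "string"}},
            "required": ["order_id"],
        },
        "permission_policy": {"type": "always_ask"},
    },
    # With type alone, every memory tool is enabled with always_allow.
    {"type": "memory_toolset_20261030"},
]


def handle_custom_tool_use(
    event: Event,
    run_tool: Callable[[Event], Any],
    ask_user: Callable[[Event], bool],
    send_confirmation: Callable[[str, bool], None],  # stands in for user.tool_confirmation
    send_result: Callable[[str, Any], None],  # stands in for user.custom_tool_result
) -> None:
    """React to one agent.custom_tool_use event (field names and values assumed)."""
    decision = event["evaluated_permission"]
    if decision == "deny":
        return  # the server closes the call itself; do not run the tool
    if decision == "ask":
        allowed = ask_user(event)
        send_confirmation(event["id"], allowed)  # confirm before running
        if not allowed:
            return
    elif decision != "allow":
        raise ValueError(f"unexpected evaluated_permission: {decision!r}")
    send_result(event["id"], run_tool(event))
```

Branching on `evaluated_permission` instead of the configured policy lets one handler cover `auto`, where the decision can differ from call to call.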

- `environment_id: string`

  ARN of the sandbox where the session's built-in tools run. Up to 2048 printable ASCII characters, with no space and no `#`.

  maxLength: 2048, pattern: ^arn:[!-"$-~]*$

- `budget: optional BetaManagedAgentsBudgetLimit`

  Enforced spend ceiling for the session. Omit to create an uncapped session. Every model the session can run (the agent's model and the model of each agent in its `multiagent` roster) must have a list price, or the request fails with a 400 error.

  If the service does not support this field, the request fails with a 400 error that names `budget`, and the session is not created. A retry does not help. A session created without this field has no spend ceiling, so send the request again without it only if you accept that.

  - `type: "limit"`

  - `max_list_cost: BetaMonetaryAmount`

    Maximum list cost the session may accrue. List price is used regardless of any negotiated discount, so the cap takes effect at or before the point where the actual charge reaches this amount.

    - `amount: string`

      Amount in minor units of the currency, as an integer decimal string with no leading zeros: "2500" is $25.00 and "50" is fifty cents. A string rather than a number so no float rounding is ever applied.

      maxLength: 19, pattern: ^(0|[1-9]\d*)$

    - `currency: BetaCurrency`

      Uppercase ISO-4217 currency code. `USD` is the only currency currently supported; the accepted set is closed and grows only when a new currency is priced.
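
Because `amount` is an integer string in minor units, a dollar figure has to be converted without floats. A minimal sketch, assuming USD (100 cents per dollar) and a hypothetical helper named `usd_budget`:

```python
from decimal import Decimal


def usd_budget(dollars: str) -> dict:
    """Hypothetical helper: build a `budget` object from a dollar string."""
    cents = Decimal(dollars) * 100  # Decimal avoids binary float rounding
    if cents < 0 or cents != cents.to_integral_value():
        raise ValueError("amount must be a non-negative whole number of cents")
    amount = str(int(cents))  # int() drops the fraction and leading zeros
    if len(amount) > 19:
        raise ValueError("amount is longer than 19 characters")
    return {"type": "limit", "max_list_cost": {"amount": amount, "currency": "USD"}}


print(usd_budget("25.00")["max_list_cost"]["amount"])  # 2500
```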

- `execution_identity: optional BetaManagedAgentsBedrockExecutionIdentityParams`

  The IAM role in your account that the session runs as, given as an object: `{"type": "aws_role", "role_arn": "<role ARN>"}`. It is not the execution role of the sandbox that `environment_id` names. The top-level `role_arn` is the older name for this field; use this field in new code. A request with both fails with a 400 error. If the agent has a list of allowed roles (no response shows this list), the role must be in that list, even when the session takes the agent's role, or the request fails with a 400 error. If that happens, use a new agent, which has no list.

  If you sign in as an IAM role, name the role here. If you leave out this field and `role_arn`, Amazon Bedrock can add a role, the session can take the agent's `execution_identity`, or the request can fail with a 400 error. To be sure of the role, name it.

  If you signed in through an identity provider (`person_actor`), you cannot name a role: a request that includes this field or `role_arn` fails. Amazon Bedrock can also refuse every agent operation, such as create agent and list agents. Leave out this field and `role_arn`, and set `agent` to only the ID of an agent that has an `execution_identity`. Only a caller that signs in as an IAM role can create that agent and give you its ID. The session runs as the agent's role. A create-session request on an agent with no role fails with a 400 error.

  - `BetaManagedAgentsAWSRoleExecutionIdentityParams object`

    An AWS IAM role principal.

    - `type: "aws_role"`

    - `role_arn: string`

      The IAM role's ARN, e.g. "arn:aws:iam::123456789012:role/my-agent-runner". Maximum 2048 characters.

      maxLength: 2048, pattern: ^arn:aws(-[a-z]+)*:iam::[0-9]{12}:role/[\w+=,.@/-]+$
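
The rules for naming a role depend on how the caller signed in. The sketch below encodes them as a client-side check; `identity_fields` is a hypothetical helper, and requiring a role for IAM callers is a conservative choice based on the advice to name the role, not a server rule.

```python
import re
from typing import Optional

# Pattern copied from the role_arn field; fullmatch supplies the anchors.
ROLE_ARN = re.compile(r"arn:aws(-[a-z]+)*:iam::[0-9]{12}:role/[\w+=,.@/-]+", re.ASCII)


def identity_fields(via_identity_provider: bool, role_arn: Optional[str] = None) -> dict:
    """Hypothetical helper: return the identity fields to merge into the body."""
    if via_identity_provider:
        if role_arn is not None:
            raise ValueError("identity-provider callers cannot name a role")
        return {}  # the session runs as the agent's own role
    # Assumption: always name the role so the outcome is predictable.
    if role_arn is None or len(role_arn) > 2048 or not ROLE_ARN.fullmatch(role_arn):
        raise ValueError("provide a valid IAM role ARN")
    # Only execution_identity is sent, never the top-level role_arn as well.
    return {"execution_identity": {"type": "aws_role", "role_arn": role_arn}}
```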

- `initial_events: optional array of BetaManagedAgentsBedrockSessionInitialEventParams or null`

  Initial events to send to the `session` at creation, processed in order. Supports only `user.message` events. Maximum 50 events. Null is treated as absent.

  - `BetaManagedAgentsBedrockUserMessageEventParams object`

    Parameters for sending a user message to the session.

    - `type: "user.message"`

    - `content: array of BetaManagedAgentsBedrockUserContentBlock`

      Array of content blocks for the user message.

      - `BetaManagedAgentsTextBlock object`

        Regular text content.

        - `type: "text"`

        - `text: string`

          The text content.

          minLength: 1

      - `BetaManagedAgentsBedrockImageBlock object`

        Image content, specified directly as base64 data. Amazon Bedrock does not take an image by URL or by file ID.

        - `type: "image"`

        - `source: BetaManagedAgentsBedrockImageSource`

          The source of the image data.

          - `BetaManagedAgentsBase64ImageSource object`

            Base64-encoded image data.

            - `type: "base64"`

            - `data: string`

              Base64-encoded image data.

              minLength: 1

            - `media_type: string`

              MIME type of the image (e.g., "image/png", "image/jpeg", "image/gif", "image/webp").

              minLength: 1

      - `BetaManagedAgentsBedrockDocumentBlock object`

        Document content, specified directly as base64 data or as text. Amazon Bedrock does not take a document by URL or by file ID. A base64 document must be a PDF, with `media_type` set to `application/pdf`.

        - `type: "document"`

        - `source: BetaManagedAgentsBedrockDocumentSource`

          The source of the document data.

          - `BetaManagedAgentsBase64DocumentSource object`

            Base64-encoded document data.

            - `type: "base64"`

            - `data: string`

              Base64-encoded document data.

              minLength: 1

            - `media_type: string`

              MIME type of the document (e.g., "application/pdf").

              minLength: 1

          - `BetaManagedAgentsPlainTextDocumentSource object`

            Plain text document content.

            - `type: "text"`

            - `data: string`

              The plain text content.

              minLength: 1

            - `media_type: "text/plain"`

              MIME type of the text content. Must be "text/plain".

        - `context: optional string or null`

          Additional context about the document for the model.

        - `title: optional string or null`

          The title of the document.
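
Images and PDFs cannot be referenced by URL or file ID, so their bytes go inline as base64. A minimal sketch of one `user.message` event, assuming a hypothetical `user_message` helper and placeholder bytes in place of real files:

```python
import base64
from typing import Optional


def b64(raw: bytes) -> str:
    """Encode bytes as an ASCII base64 string."""
    return base64.b64encode(raw).decode("ascii")


def user_message(text: str, png: Optional[bytes] = None, pdf: Optional[bytes] = None) -> dict:
    """Hypothetical helper: build one entry for `initial_events`."""
    if not text:
        raise ValueError("text must not be empty")
    content = [{"type": "text", "text": text}]
    if png:
        content.append({
            "type": "image",
            "source": {"type": "base64", "media_type": "image/png", "data": b64(png)},
        })
    if pdf:
        # A base64 document must be a PDF.
        content.append({
            "type": "document",
            "source": {"type": "base64", "media_type": "application/pdf", "data": b64(pdf)},
        })
    return {"type": "user.message", "content": content}


# Placeholder bytes; read a real PDF in practice. Up to 50 events are allowed.
initial_events = [user_message("Summarize the attached report.", pdf=b"%PDF-")]
```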

- `metadata: optional map[string]`

  Arbitrary key-value metadata attached to the session. Maximum 16 pairs, keys up to 64 chars, values up to 512 chars.

- `resources: optional array of BetaManagedAgentsBedrockSessionResourceParams or null`

  Resources for the session's sandbox. Maximum 8 `memory_store` entries, and 20 of the other types together. Null is treated as absent.

  - `BetaManagedAgentsMemoryStoreResourceParam object`

    Parameters for attaching a memory store to an agent session.

    - `type: "memory_store"`

    - `memory_store_id: string`

      The memory store ID (`memstore_...`). Must belong to the caller's organization and workspace.

      pattern: ^memstore_[a-zA-Z0-9_]+$

    - `access: optional "read_write" or "read_only" or null`

      Access mode for the mounted store. Defaults to `read_write`. `read_only` mounts the store as a read-only filesystem.

      - `"read_write"`

      - `"read_only"`

    - `instructions: optional string or null`

      Per-attachment guidance for the agent on how to use this store. Rendered into the memory section of the system prompt. Max 4096 chars.

      maxLength: 4096

  - `BetaManagedAgentsS3MountResourceParams object`

    An S3 folder to mount into the session's sandbox. It is mounted each time the sandbox starts. The session's agent must have the `read` tool enabled.

    If S3 folders and files are not turned on for your account, the create-session request fails with a 400 error: ask your AWS contact.

    The session's `environment_id` must name an AgentCore Runtime on platform version V2, or an endpoint of one, and that runtime's image must be able to mount S3 folders (the Claude Managed Agents for Amazon Bedrock guide shows how to build one). Otherwise the create-session request fails with a 400 error, or every start of the sandbox fails with `s3_mount_error`.

    - `type: "s3_mount"`

    - `mount_as: "read_write" or "read_only"`

      The mode the folder is mounted in each time the sandbox starts. Required, so no folder starts writable unless you ask for it. In a `read_write` folder a tool can create, replace and delete files, but cannot append to or rename them. A save that appends, renames or changes a file in place fails and can leave the file empty, so a tool should build the file elsewhere and copy it in.

      This is only the starting mode. Code in the sandbox may be able to mount the folder again in the other mode, and can call S3 directly as the execution role of the sandbox that `environment_id` names. That role is not the one in `execution_identity`. To keep a folder read-only, give the sandbox's execution role no write access to it.

      In either mode, the sandbox's execution role must be able to list and read the folder. A folder that it can write but not read can mount while it is empty, and then fail at every start with `s3_access_denied_error` once it holds a file.

      - `"read_write"`

      - `"read_only"`

    - `mount_path: string`

      Where the folder is mounted in the sandbox: a path under `/mnt/` made of letters, digits, `.`, `_`, `-` and `/`, with no empty, `.` or `..` segment and no trailing `/`. Up to 1024 characters, and up to 255 characters in each segment. A segment is the text between two `/` characters, or the text after the last `/`. The path cannot be `/mnt/workspace` or anything under it.

      maxLength: 1024, pattern: ^/mnt(/[A-Za-z0-9._-]+)+$

    - `region: string`

      AWS Region of the bucket, such as `us-east-1`.

      minLength: 1, maxLength: 32, pattern: ^[a-z]{2}(-[a-z]+)+-[0-9]+$

    - `s3_uri: string`

      The S3 folder, as `s3://bucket/folder/` with one or more folder names. Up to 1024 characters, with any `{session_id}` filled in. The bucket must be a general purpose bucket. Use the bucket's name, not an access point alias. A folder name can be the template variable `{session_id}`. Send those characters as written: the service replaces them with the session's ID when the session is created.

      maxLength: 1024, pattern: ^s3://[a-z0-9][a-z0-9.-]{1,61}[a-z0-9](/(\{session_id\}|[A-Za-z0-9][A-Za-z0-9._-]{0,254}))+/?$

    - `description: optional string or null`

      What the folder holds. Given to the model as context. Up to 1024 characters.

      maxLength: 1024

    - `instructions: optional string or null`

      How the agent should use the folder. Given to the model as context. Up to 4096 characters.

      maxLength: 4096

    - `is_output: optional boolean or null`

      Whether the agent writes finished work to this folder. If true, the model is told to put finished work in it. Defaults to false, which null also selects. Requires `mount_as` to be `read_write`.

  - `BetaManagedAgentsS3ObjectResourceParams object`

    One S3 object to copy into the session's sandbox. It is copied when the sandbox first starts, and again at a later start only if the copy is gone. To keep a changed file, have the agent save it in an `s3_mount` folder mounted `read_write`. An object can be up to 100 MB, and the objects of one session up to 250 MB in all, where 1 MB is 1,000,000 bytes.

    If S3 folders and files are not turned on for your account, the create-session request fails with a 400 error: ask your AWS contact.

    The session's `environment_id` must name an AgentCore Runtime on platform version V2, or an endpoint of one, and that runtime's image must support S3 folders and files (the Claude Managed Agents for Amazon Bedrock guide shows how to build one). Otherwise the create-session request fails with a 400 error, or every start of the sandbox fails with `s3_copy_error`.

    The session's agent must have the `read` tool enabled. The sandbox's execution role must be able to read the object. That role is not the one in `execution_identity`.

    - `type: "s3_object"`

    - `mount_path: string`

      Full path of the copied file, including its name: a path under `/mnt/` made of letters, digits, `.`, `_`, `-` and `/`, with no empty, `.` or `..` segment and no trailing `/`. Up to 1024 characters, and up to 255 characters in each segment. A segment is the text between two `/` characters, or the text after the last `/`. The path cannot be `/mnt/workspace` itself, but a path under it is accepted.

      The copy fails with `s3_copy_error` if the session's tools cannot write to the path, so use one they can write to, such as a path under `/mnt/workspace`. It fails with `mount_path_conflict_error` if the path is on storage shared between sessions.

      maxLength: 1024, pattern: ^/mnt(/[A-Za-z0-9._-]+)+$

    - `region: string`

      AWS Region of the bucket, such as `us-east-1`.

      minLength: 1, maxLength: 32, pattern: ^[a-z]{2}(-[a-z]+)+-[0-9]+$

    - `s3_uri: string`

      The S3 object, as `s3://bucket/name` or `s3://bucket/folder/name`, with no trailing `/`. Up to 1024 bytes in total, with any `{session_id}` filled in, and up to 255 bytes in each name after the bucket. The bucket must be a general purpose bucket. Use the bucket's name, not an access point alias.

      Each folder name must begin with an ASCII letter or digit and hold only ASCII letters, digits, `.`, `_` and `-`.

      The object's own name is accepted if it follows the same rule. Other names can fail with a 400 error, as `Q3 report.xlsx` does, and a retry does not help. Copy the object to a name that follows the rule, and send that name. For more on object names, see the Claude Managed Agents for Amazon Bedrock guide.

      Any name after the bucket can instead be exactly the template variable `{session_id}`, with no other text in that name. Send those characters as written: the service replaces them with the session's ID when the session is created.

      maxLength: 1024, pattern: ^s3://[a-z0-9][a-z0-9.-]{1,61}[a-z0-9]/((\{session_id\}|[A-Za-z0-9][A-Za-z0-9._-]{0,254})/)*(\{session_id\}|[^\x00-\x20\x22-\x25\x2A\x2D\x2F\x3C\x3E\x3F\x5B-\x5E\x60\x7B-\x9F][^\x00-\x1F\x22-\x25\x2A\x2F\x3C\x3E\x3F\x5B-\x5E\x60\x7B-\x9F]{0,254})$

    - `description: optional string or null`

      What the file holds. Given to the model as context. Up to 1024 characters.

      maxLength: 1024

    - `instructions: optional string or null`

      How the agent should use the file. Given to the model as context. Up to 4096 characters.

      maxLength: 4096

  - `BetaManagedAgentsSandboxPathResourceParams object`

    A folder or file that the session's sandbox already holds. Nothing is mounted, and the path is not checked to exist. The session's agent must have the `read` tool enabled.

    - `type: "sandbox_path"`

    - `path: string`

      Absolute path of the folder or file. Up to 1024 printable ASCII characters, with no ".." segment and no template variable.

      minLength: 1, maxLength: 1024, pattern: ^/[\x20-\x7E]*$

    - `description: optional string or null`

      What the path holds. Given to the model as context. Up to 1024 characters.

      maxLength: 1024

    - `instructions: optional string or null`

      How the agent should use the path. Given to the model as context. Up to 4096 characters.

      maxLength: 4096

    - `is_output: optional boolean or null`

      Whether the agent writes finished work to this path. If true, the model is told to put finished work in it. Defaults to false, which null also selects.
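
A sample `resources` array with one entry of each type, plus a partial client-side check of the count limits, the `mount_path` rules, and the `is_output` rule. This is a sketch: the bucket, store ID, paths, and the `check_resources` helper are hypothetical, and the server remains the authority on what it accepts.

```python
import re

MOUNT_PATH = re.compile(r"/mnt(/[A-Za-z0-9._-]+)+")  # from the mount_path pattern
WORKSPACE = "/mnt/workspace"


def check_resources(resources: list) -> None:
    """Hypothetical partial check; raises ValueError on a rule violation."""
    stores = sum(r["type"] == "memory_store" for r in resources)
    if stores > 8 or len(resources) - stores > 20:
        raise ValueError("too many resources")
    for r in resources:
        if r["type"] not in ("s3_mount", "s3_object"):
            continue
        path = r["mount_path"]
        if len(path) > 1024 or not MOUNT_PATH.fullmatch(path):
            raise ValueError(f"bad mount_path: {path}")
        if any(s in (".", "..") or len(s) > 255 for s in path.split("/")[1:]):
            raise ValueError(f"bad segment in: {path}")
        if path == WORKSPACE:
            raise ValueError("mount_path cannot be /mnt/workspace")
        if r["type"] == "s3_mount":
            # Folders cannot be under the workspace; copied objects can.
            if path.startswith(WORKSPACE + "/"):
                raise ValueError("s3_mount cannot be under /mnt/workspace")
            if r.get("is_output") and r["mount_as"] != "read_write":
                raise ValueError("is_output needs mount_as read_write")


# Hypothetical names throughout. {session_id} is sent literally.
resources = [
    {"type": "memory_store", "memory_store_id": "memstore_example", "access": "read_only"},
    {"type": "s3_mount", "mount_as": "read_write", "mount_path": "/mnt/outputs",
     "region": "us-east-1", "s3_uri": "s3://example-bucket/runs/{session_id}/",
     "is_output": True},
    {"type": "s3_object", "mount_path": "/mnt/workspace/input.csv",
     "region": "us-east-1", "s3_uri": "s3://example-bucket/data/input.csv"},
    {"type": "sandbox_path", "path": "/opt/reference", "description": "Reference files"},
]
check_resources(resources)
```

Using `{session_id}` as a folder name gives each session its own output folder without knowing the ID before the session is created.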

- `role_arn: optional string`

  IAM role the session runs as, in your account. Up to 2048 characters. This is the older name for `execution_identity`, and every rule described for that field applies to it. A request with both fields fails with a 400 error. An empty string does not count as omitting this field: the request fails with a 400 error.

  maxLength: 2048, pattern: ^arn:[!-9;-~]+:iam::[!-9;-~]+:role/[!-~]+$

- `title: optional string or null`

  Human-readable session title.

  maxLength: 500

- `working_directory: optional string or null`

  Absolute path in the sandbox where the session's built-in tools start. Up to 1024 printable ASCII characters, with no ".." segment. Defaults to `/mnt/workspace`, which null and an empty string also select.

  maxLength: 1024, pattern: ^(/[ -~]*)?$
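
The parameters above can be combined into one request. A minimal sketch that builds the request without sending it: the base URL, agent ID, and both ARNs are placeholders, `build_create_session` is a hypothetical helper, and authentication is left out because it depends on how you sign in.

```python
import json
import re
import urllib.request

BASE_URL = "https://bedrock.example.invalid"  # placeholder, not a real endpoint


def build_create_session(body: dict) -> urllib.request.Request:
    """Hypothetical helper: check a few limits, then build the POST request."""
    env = body["environment_id"]
    if len(env) > 2048 or not re.fullmatch(r'arn:[!-"$-~]*', env):
        raise ValueError("environment_id must be an ARN with no space or '#'")
    if "execution_identity" in body and "role_arn" in body:
        raise ValueError("send execution_identity or role_arn, not both")
    metadata = body.get("metadata", {})
    if len(metadata) > 16 or any(len(k) > 64 or len(v) > 512 for k, v in metadata.items()):
        raise ValueError("metadata exceeds its limits")
    return urllib.request.Request(
        BASE_URL + "/anthropic/v1/sessions",
        data=json.dumps(body).encode("utf-8"),
        headers={
            "content-type": "application/json",
            "anthropic-beta": "managed-agents-2026-04-01",  # required while in beta
        },
        method="POST",
    )


request = build_create_session({
    "agent": "AGENT_ID",  # placeholder
    "environment_id": "arn:aws:bedrock-agentcore:us-east-1:123456789012:runtime/example",  # placeholder
    "execution_identity": {
        "type": "aws_role",
        "role_arn": "arn:aws:iam::123456789012:role/my-agent-runner",  # placeholder
    },
    "budget": {"type": "limit", "max_list_cost": {"amount": "2500", "currency": "USD"}},
    "title": "Example session",
    "metadata": {"team": "docs"},
    "initial_events": [
        {"type": "user.message", "content": [{"type": "text", "text": "Hello"}]}
    ],
})
```

`working_directory` is omitted here, so the built-in tools start in `/mnt/workspace`.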

## Returns

- `BetaManagedAgentsBedrockSession object`

  A Managed Agents `session` on Amazon Bedrock.

  - `type: "session"`

  - `id: string`

    Unique identifier of the session.

    maxLength: 64, pattern: ^sesn_(local_)?01[1-9A-HJ-NP-Za-km-z]{22,}$

  - `agent: BetaManagedAgentsBedrockSessionAgent`

    The session's copy of its agent.

    - `type: "agent"`

    - `id: string`

      Unique identifier of the agent.

    - `description: string or null`

      Description of what the agent does. Null if unset.

    - `mcp_servers: array of BetaManagedAgentsGatewayMCPServer`

      MCP servers the agent connects to.

      - `BetaManagedAgentsAWSAgentCoreGatewayMCPServer object`

        MCP server connection through an Amazon Bedrock AgentCore gateway as returned in API responses.

        - `type: "aws_agentcore_gateway"`

        - `gateway_arn: string`

          ARN of the gateway.

        - `name: string`

          Unique name of this server, referenced by `mcp_toolset` configurations.

    - `model: BetaManagedAgentsModelConfig`

      Model the agent uses.

      - `id: BetaManagedAgentsModel`

        The model that will power your agent.

        See [models](https://docs.anthropic.com/en/docs/models-overview) for additional details and options.

        - `"claude-opus-5-6"`

          Powerful intelligence for coding, knowledge work, and long-running agents

        - `"claude-sonnet-5-6"`

          Efficient model for coding and agents

        - `"claude-fable-5-2"`

          Built for the most ambitious work in coding, enterprise workflows, and the sciences

        - `"claude-haiku-5-5"`

          Fastest model for high-volume, real-time tasks

        - `"claude-sonnet-5-5"`

          Efficient model for coding and agents

        - `"claude-opus-5-5"`

          Powerful intelligence for coding, knowledge work, and long-running agents

        - `"claude-fable-5-1"`

          Frontier intelligence for ambitious tasks across coding, scientific discovery, and enterprise workflows

        - `"claude-sonnet-5"`

          Efficient model for coding and agents

        - `"claude-fable-5"`

          Next generation of intelligence for the hardest knowledge work and coding problems

        - `"claude-opus-5"`

          Powerful intelligence for long-running agents and coding

        - `"claude-opus-4-8"`

          Powerful intelligence for long-running agents and coding

        - `"claude-opus-4-7"`

          Powerful intelligence for long-running agents and coding

        - `"claude-opus-4-6"`

          Powerful intelligence for long-running agents and coding

        - `"claude-sonnet-4-6"`

          Best combination of speed and intelligence

        - `"claude-haiku-4-5"`

        - `"claude-haiku-4-5-20251001"`

        - `"claude-opus-4-5"`

          **Deprecated**: Will reach end-of-life on January 22, 2027. Please migrate to claude-opus-5-5. Visit https://docs.anthropic.com/en/docs/resources/model-deprecations for more information.

          Powerful intelligence for long-running agents and coding

        - `"claude-opus-4-5-20251101"`

          **Deprecated**: Will reach end-of-life on January 22, 2027. Please migrate to claude-opus-5-5. Visit https://docs.anthropic.com/en/docs/resources/model-deprecations for more information.

          Powerful intelligence for long-running agents and coding

        - `string`

      - `effort: optional BetaManagedAgentsEffortLow or BetaManagedAgentsEffortMedium or BetaManagedAgentsEffortHigh or 2 more`

        How hard Claude works on each inference call. One of `low`, `medium`, `high`, `xhigh`, `max`. Always present; resolved to the per-model default at save time when not supplied.

        - `BetaManagedAgentsEffortLow object`

          Low effort. Favors latency over reasoning depth.

          - `type: "low"`

        - `BetaManagedAgentsEffortMedium object`

          Medium effort. Balances latency and reasoning depth.

          - `type: "medium"`

        - `BetaManagedAgentsEffortHigh object`

          High effort. Favors reasoning depth.

          - `type: "high"`

        - `BetaManagedAgentsEffortXHigh object`

          Extra-high effort. Not all models accept this level.

          - `type: "xhigh"`

        - `BetaManagedAgentsEffortMax object`

          Maximum effort. Favors reasoning depth over latency.

          - `type: "max"`

      - `inference_geo: optional string`

        Geographic region for model inference. When unset, requests fall back to the workspace's `default_inference_geo`.

      - `speed: optional "standard" or "fast"`

        Inference speed mode. `fast` provides significantly faster output token generation at premium pricing. Defaults to `standard`. Not all models support `fast`; invalid combinations are rejected at create time.

        - `"standard"`

        - `"fast"`

    - `multiagent: BetaManagedAgentsBedrockSessionMultiagent or null`

      Resolved multiagent orchestration configuration. Null when the agent is single-threaded.

      - `BetaManagedAgentsBedrockSessionMultiagentCoordinator object`

        Resolved coordinator topology with full agent definitions for each roster member.

        - `type: "coordinator"`

        - `agents: array of BetaManagedAgentsBedrockSessionRosterEntry`

          Full `agent` definitions the coordinator may spawn as session threads.

          - `BetaManagedAgentsBedrockSessionThreadAgent object`

            Resolved `agent` definition for a single `session_thread` on Amazon Bedrock. Snapshot of the agent at thread creation time. The multiagent roster is not repeated here; read it from the session's `agent`.

            - `type: "agent"`

            - `id: string`

              Unique identifier of the agent.

            - `description: string or null`

              Description of what the agent does. Null if unset.

            - `mcp_servers: array of BetaManagedAgentsGatewayMCPServer`

              MCP servers the agent connects to.

              - `BetaManagedAgentsAWSAgentCoreGatewayMCPServer object`

                MCP server connection through an Amazon Bedrock AgentCore gateway as returned in API responses.

            - `model: BetaManagedAgentsModelConfig`

              Model the agent uses.

            - `name: string`

              Human-readable name of the agent.

            - `skills: array of BetaManagedAgentsSandboxSkill`

              Folders of skills available to the agent, with `{session_id}` filled in.

              - `BetaManagedAgentsSandboxPathSkill object`

                A folder in the session's sandbox that contains skills, as returned in API responses.

                - `type: "sandbox_path"`

                - `path: string`

                  Absolute path of the folder.

              - `BetaManagedAgentsS3MountSkill object`

                An S3 folder that contains skills, as returned in API responses.

                - `type: "s3_mount"`

                - `mount_path: string`

                  Where the folder is mounted in the sandbox.

                - `region: string`

                  AWS Region of the bucket.

                - `s3_uri: string`

                  The S3 folder, with exactly one trailing `/`. `{session_id}` is returned as written.

            - `system: string or null`

              System prompt. Null if unset.

            - `tools: array of BetaManagedAgentsBedrockAgentTool`

              Tool configurations available to the agent.

              - `BetaManagedAgentsAgentToolset20260401 object`

                - `type: "agent_toolset_20260401"`

                - `configs: array of BetaManagedAgentsAgentToolConfig`

                  - `BetaManagedAgentsBashToolConfig object`

                    Configuration for the bash tool.

                    - `type: "bash"`

                    - `enabled: boolean`

                    - `name: "bash"`

                    - `permission_policy: BetaManagedAgentsAlwaysAllowPolicy or BetaManagedAgentsAlwaysAskPolicy or BetaManagedAgentsAutoPolicy`

                      Permission policy for tool execution.

                      - `BetaManagedAgentsAlwaysAllowPolicy object`

                        Tool calls are automatically approved without user confirmation.

                        - `type: "always_allow"`

                      - `BetaManagedAgentsAlwaysAskPolicy object`

                        Tool calls require user confirmation before execution.

                        - `type: "always_ask"`

                      - `BetaManagedAgentsAutoPolicy object`

                        The server evaluates each tool call individually, based on the tool, its input, and the session content so far. A call judged safe evaluates to allow, and a call judged high-risk evaluates to deny. If the server cannot reach a judgment, the call evaluates to ask or, for some causes, to deny (for example, when the organization is out of credits or has reached a spend limit).

                        - `type: "auto"`

                  - `BetaManagedAgentsEditToolConfig object`

                    Configuration for the edit tool.

                    - `type: "edit"`

                    - `enabled: boolean`

                    - `name: "edit"`

                    - `permission_policy: BetaManagedAgentsAlwaysAllowPolicy or BetaManagedAgentsAlwaysAskPolicy or BetaManagedAgentsAutoPolicy`

                      Permission policy for tool execution.

                      - `BetaManagedAgentsAlwaysAllowPolicy object`

                        Tool calls are automatically approved without user confirmation.

                      - `BetaManagedAgentsAlwaysAskPolicy object`

                        Tool calls require user confirmation before execution.

                      - `BetaManagedAgentsAutoPolicy object`

                        The server evaluates each tool call individually. Based on the tool, its input, and the session content so far, it allows calls it judges safe and denies calls it judges high-risk. If the server cannot reach a judgment, the call evaluates to ask, or to deny for some causes, such as when the organization is out of credits or has reached a spend limit.

                  - `BetaManagedAgentsReadToolConfig object`

                    Configuration for the read tool.

                    - `type: "read"`

                    - `enabled: boolean`

                    - `name: "read"`

                    - `permission_policy: BetaManagedAgentsAlwaysAllowPolicy or BetaManagedAgentsAlwaysAskPolicy or BetaManagedAgentsAutoPolicy`

                      Permission policy for tool execution.

                      - `BetaManagedAgentsAlwaysAllowPolicy object`

                        Tool calls are automatically approved without user confirmation.

                      - `BetaManagedAgentsAlwaysAskPolicy object`

                        Tool calls require user confirmation before execution.

                      - `BetaManagedAgentsAutoPolicy object`

                        The server evaluates each tool call individually. Based on the tool, its input, and the session content so far, it allows calls it judges safe and denies calls it judges high-risk. If the server cannot reach a judgment, the call evaluates to ask, or to deny for some causes, such as when the organization is out of credits or has reached a spend limit.

                  - `BetaManagedAgentsWriteToolConfig object`

                    Configuration for the write tool.

                    - `type: "write"`

                    - `enabled: boolean`

                    - `name: "write"`

                    - `permission_policy: BetaManagedAgentsAlwaysAllowPolicy or BetaManagedAgentsAlwaysAskPolicy or BetaManagedAgentsAutoPolicy`

                      Permission policy for tool execution.

                      - `BetaManagedAgentsAlwaysAllowPolicy object`

                        Tool calls are automatically approved without user confirmation.

                      - `BetaManagedAgentsAlwaysAskPolicy object`

                        Tool calls require user confirmation before execution.

                      - `BetaManagedAgentsAutoPolicy object`

                        The server evaluates each tool call individually. Based on the tool, its input, and the session content so far, it allows calls it judges safe and denies calls it judges high-risk. If the server cannot reach a judgment, the call evaluates to ask, or to deny for some causes, such as when the organization is out of credits or has reached a spend limit.

                  - `BetaManagedAgentsGlobToolConfig object`

                    Configuration for the glob tool.

                    - `type: "glob"`

                    - `enabled: boolean`

                    - `name: "glob"`

                    - `permission_policy: BetaManagedAgentsAlwaysAllowPolicy or BetaManagedAgentsAlwaysAskPolicy or BetaManagedAgentsAutoPolicy`

                      Permission policy for tool execution.

                      - `BetaManagedAgentsAlwaysAllowPolicy object`

                        Tool calls are automatically approved without user confirmation.

                      - `BetaManagedAgentsAlwaysAskPolicy object`

                        Tool calls require user confirmation before execution.

                      - `BetaManagedAgentsAutoPolicy object`

                        The server evaluates each tool call individually. Based on the tool, its input, and the session content so far, it allows calls it judges safe and denies calls it judges high-risk. If the server cannot reach a judgment, the call evaluates to ask, or to deny for some causes, such as when the organization is out of credits or has reached a spend limit.

                  - `BetaManagedAgentsGrepToolConfig object`

                    Configuration for the grep tool.

                    - `type: "grep"`

                    - `enabled: boolean`

                    - `name: "grep"`

                    - `permission_policy: BetaManagedAgentsAlwaysAllowPolicy or BetaManagedAgentsAlwaysAskPolicy or BetaManagedAgentsAutoPolicy`

                      Permission policy for tool execution.

                      - `BetaManagedAgentsAlwaysAllowPolicy object`

                        Tool calls are automatically approved without user confirmation.

                      - `BetaManagedAgentsAlwaysAskPolicy object`

                        Tool calls require user confirmation before execution.

                      - `BetaManagedAgentsAutoPolicy object`

                        The server evaluates each tool call individually. Based on the tool, its input, and the session content so far, it allows calls it judges safe and denies calls it judges high-risk. If the server cannot reach a judgment, the call evaluates to ask, or to deny for some causes, such as when the organization is out of credits or has reached a spend limit.

                  - `BetaManagedAgentsWebFetchToolConfig object`

                    Configuration for the `web_fetch` tool.

                    - `type: "web_fetch"`

                    - `enabled: boolean`

                    - `name: "web_fetch"`

                    - `permission_policy: BetaManagedAgentsAlwaysAllowPolicy or BetaManagedAgentsAlwaysAskPolicy or BetaManagedAgentsAutoPolicy`

                      Permission policy for tool execution.

                      - `BetaManagedAgentsAlwaysAllowPolicy object`

                        Tool calls are automatically approved without user confirmation.

                      - `BetaManagedAgentsAlwaysAskPolicy object`

                        Tool calls require user confirmation before execution.

                      - `BetaManagedAgentsAutoPolicy object`

                        The server evaluates each tool call individually. Based on the tool, its input, and the session content so far, it allows calls it judges safe and denies calls it judges high-risk. If the server cannot reach a judgment, the call evaluates to ask, or to deny for some causes, such as when the organization is out of credits or has reached a spend limit.

                    - `url_sources: BetaManagedAgentsWebFetchURLSources or null`

                      Which sources contribute URLs the tool may fetch, always in the object form. Null when not set, which allows every source.

                      - `client_tool_results: BetaManagedAgentsWebFetchURLSourceToolFilter or null`

                        Which custom tools' results contribute URLs that may be fetched. Null when not set, which allows every custom tool's results.

                        - `BetaManagedAgentsWebFetchURLSourceAll object`

                          Every URL from this source may be fetched. This is the default.

                          - `type: "all"`

                        - `BetaManagedAgentsWebFetchURLSourceNone object`

                          This source contributes no URLs that may be fetched.

                          - `type: "none"`

                        - `BetaManagedAgentsWebFetchURLSourceOnly object`

                          Only the named tools' results contribute URLs that may be fetched.

                          - `type: "only"`

                          - `tools: array of BetaManagedAgentsWebFetchURLSourceToolReference`

                            The tools whose results contribute. Between 1 and 128 entries, each with a different name. An empty list is rejected; use "none" to exclude every tool's results.

                            - `type: "tool_reference"`

                              Must be "tool_reference".

                            - `name: string`

                              Name of the tool. Matching is exact and case-sensitive.

                              minLength: 1, maxLength: 128

                        - `BetaManagedAgentsWebFetchURLSourceExcept object`

                          Every tool's results contribute URLs that may be fetched, except the named tools' results.

                          - `type: "except"`

                          - `tools: array of BetaManagedAgentsWebFetchURLSourceToolReference`

                            The tools whose results do not contribute. Between 1 and 128 entries, each with a different name. An empty list is rejected; use "all" to include every tool's results.

                            - `type: "tool_reference"`

                              Must be "tool_reference".

                            - `name: string`

                              Name of the tool. Matching is exact and case-sensitive.

                              minLength: 1, maxLength: 128

                      - `server_tool_results: BetaManagedAgentsWebFetchURLSourceToolFilter or null`

                        Which of the `web_search` and `web_fetch` tools' results contribute URLs that may be fetched. Null when not set, which allows both.

                      - `user_input: BetaManagedAgentsWebFetchURLSourceUserInput or null`

                        Whether URLs in the text of user messages may be fetched. Null when not set, which allows them.

                        - `BetaManagedAgentsWebFetchURLSourceAll object`

                          Every URL from this source may be fetched. This is the default.

                        - `BetaManagedAgentsWebFetchURLSourceNone object`

                          This source contributes no URLs that may be fetched.

                    - `allowed_domains: optional array of string`

                    - `blocked_domains: optional array of string`

                    - `max_content_tokens: optional number or null`

                      format: int32

                  - `BetaManagedAgentsWebSearchToolConfig object`

                    Configuration for the `web_search` tool.

                    - `type: "web_search"`

                    - `enabled: boolean`

                    - `name: "web_search"`

                    - `permission_policy: BetaManagedAgentsAlwaysAllowPolicy or BetaManagedAgentsAlwaysAskPolicy or BetaManagedAgentsAutoPolicy`

                      Permission policy for tool execution.

                      - `BetaManagedAgentsAlwaysAllowPolicy object`

                        Tool calls are automatically approved without user confirmation.

                      - `BetaManagedAgentsAlwaysAskPolicy object`

                        Tool calls require user confirmation before execution.

                      - `BetaManagedAgentsAutoPolicy object`

                        The server evaluates each tool call individually. Based on the tool, its input, and the session content so far, it allows calls it judges safe and denies calls it judges high-risk. If the server cannot reach a judgment, the call evaluates to ask, or to deny for some causes, such as when the organization is out of credits or has reached a spend limit.

                    - `allowed_domains: optional array of string`

                    - `blocked_domains: optional array of string`

                    - `user_location: optional BetaManagedAgentsUserLocation or null`

                      Approximate user location for search result localization.

                      - `type: "approximate"`

                        Location precision. Only "approximate" is supported.

                      - `city: optional string or null`

                        City name.

                        minLength: 1, maxLength: 255

                      - `country: optional string or null`

                        Two-letter ISO 3166-1 country code, uppercase.

                        pattern: ^[A-Z]{2}$

                      - `region: optional string or null`

                        Region or state name.

                        minLength: 1, maxLength: 255

                      - `timezone: optional string or null`

                        IANA timezone identifier, e.g. "America/Los_Angeles".

                        minLength: 1, maxLength: 255

                - `default_config: BetaManagedAgentsAgentToolsetDefaultConfig`

                  Resolved default configuration for agent tools.

                  - `enabled: boolean`

                  - `permission_policy: BetaManagedAgentsAlwaysAllowPolicy or BetaManagedAgentsAlwaysAskPolicy or BetaManagedAgentsAutoPolicy`

                    Permission policy for tool execution.

                    - `BetaManagedAgentsAlwaysAllowPolicy object`

                      Tool calls are automatically approved without user confirmation.

                    - `BetaManagedAgentsAlwaysAskPolicy object`

                      Tool calls require user confirmation before execution.

                    - `BetaManagedAgentsAutoPolicy object`

                      The server evaluates each tool call individually. Based on the tool, its input, and the session content so far, it allows calls it judges safe and denies calls it judges high-risk. If the server cannot reach a judgment, the call evaluates to ask, or to deny for some causes, such as when the organization is out of credits or has reached a spend limit.

              - `BetaManagedAgentsMCPToolset object`

                - `type: "mcp_toolset"`

                - `configs: array of BetaManagedAgentsMCPToolConfig`

                  - `enabled: boolean`

                  - `name: string`

                  - `permission_policy: BetaManagedAgentsAlwaysAllowPolicy or BetaManagedAgentsAlwaysAskPolicy or BetaManagedAgentsAutoPolicy`

                    Permission policy for tool execution.

                    - `BetaManagedAgentsAlwaysAllowPolicy object`

                      Tool calls are automatically approved without user confirmation.

                    - `BetaManagedAgentsAlwaysAskPolicy object`

                      Tool calls require user confirmation before execution.

                    - `BetaManagedAgentsAutoPolicy object`

                      The server evaluates each tool call individually. Based on the tool, its input, and the session content so far, it allows calls it judges safe and denies calls it judges high-risk. If the server cannot reach a judgment, the call evaluates to ask, or to deny for some causes, such as when the organization is out of credits or has reached a spend limit.

                - `default_config: BetaManagedAgentsMCPToolsetDefaultConfig`

                  Resolved default configuration for all tools from an MCP server.

                  - `enabled: boolean`

                  - `permission_policy: BetaManagedAgentsAlwaysAllowPolicy or BetaManagedAgentsAlwaysAskPolicy or BetaManagedAgentsAutoPolicy`

                    Permission policy for tool execution.

                    - `BetaManagedAgentsAlwaysAllowPolicy object`

                      Tool calls are automatically approved without user confirmation.

                    - `BetaManagedAgentsAlwaysAskPolicy object`

                      Tool calls require user confirmation before execution.

                    - `BetaManagedAgentsAutoPolicy object`

                      The server evaluates each tool call individually. Based on the tool, its input, and the session content so far, it allows calls it judges safe and denies calls it judges high-risk. If the server cannot reach a judgment, the call evaluates to ask, or to deny for some causes, such as when the organization is out of credits or has reached a spend limit.

                - `mcp_server_name: string`

              - `BetaManagedAgentsCustomTool object`

                A custom tool as returned in API responses.

                - `type: "custom"`

                - `description: string`

                - `input_schema: BetaManagedAgentsCustomToolInputSchema`

                  JSON Schema for custom tool input parameters.

                  - `type: "object"`

                  - `properties: optional map[unknown] or null`

                  - `required: optional array of string or null`

                - `name: string`

                - `permission_policy: optional BetaManagedAgentsAlwaysAllowPolicy or BetaManagedAgentsAlwaysAskPolicy or BetaManagedAgentsAutoPolicy`

                  Permission policy for this tool. Can be absent when none was set, which means `always_allow`.

                  - `BetaManagedAgentsAlwaysAllowPolicy object`

                    Tool calls are automatically approved without user confirmation.

                  - `BetaManagedAgentsAlwaysAskPolicy object`

                    Tool calls require user confirmation before execution.

                  - `BetaManagedAgentsAutoPolicy object`

                    The server evaluates each tool call individually. Based on the tool, its input, and the session content so far, it allows calls it judges safe and denies calls it judges high-risk. If the server cannot reach a judgment, the call evaluates to ask, or to deny for some causes, such as when the organization is out of credits or has reached a spend limit.

              - `BetaManagedAgentsMemoryToolset20261030 object`

                The memory toolset of an agent, with every default filled in.

                - `type: "memory_toolset_20261030"`

                - `configs: array of BetaManagedAgentsMemoryToolConfig`

                  The entries sent in the request, in the same order. Empty if the request sent none.

                  - `type: BetaManagedAgentsMemoryToolName`

                    The same value as `name`.

                    - `"memory_list"`

                    - `"memory_read"`

                    - `"memory_search"`

                    - `"memory_write"`

                    - `"memory_str_replace"`

                    - `"memory_append"`

                    - `"memory_delete"`

                  - `enabled: boolean`

                  - `name: BetaManagedAgentsMemoryToolName`

                    Memory tool identifier. `memory_list`, `memory_read`, and `memory_search` are read tools. `memory_write`, `memory_str_replace`, `memory_append`, and `memory_delete` are write tools.

                  - `permission_policy: BetaManagedAgentsAlwaysAllowPolicy or BetaManagedAgentsAlwaysAskPolicy or BetaManagedAgentsAutoPolicy`

                    Permission policy for tool execution.

                    - `BetaManagedAgentsAlwaysAllowPolicy object`

                      Tool calls are automatically approved without user confirmation.

                    - `BetaManagedAgentsAlwaysAskPolicy object`

                      Tool calls require user confirmation before execution.

                    - `BetaManagedAgentsAutoPolicy object`

                      The server evaluates each tool call individually. Based on the tool, its input, and the session content so far, it allows calls it judges safe and denies calls it judges high-risk. If the server cannot reach a judgment, the call evaluates to ask, or to deny for some causes, such as when the organization is out of credits or has reached a spend limit.

                - `default_config: BetaManagedAgentsAgentToolsetDefaultConfig`

                  Resolved default configuration for agent tools.

            - `version: number`

              Version of the agent the snapshot was taken from.

              format: int32

    - `name: string`

      Human-readable name of the agent.

    - `skills: array of BetaManagedAgentsSandboxSkill`

      Folders of skills available to the agent, with `{session_id}` filled in.

      - `BetaManagedAgentsSandboxPathSkill object`

        A folder in the session's sandbox that contains skills, as returned in API responses.

      - `BetaManagedAgentsS3MountSkill object`

        An S3 folder that contains skills, as returned in API responses.

    - `system: string or null`

      System prompt. Null if unset.

    - `tools: array of BetaManagedAgentsBedrockAgentTool`

      Tool configurations available to the agent.

      - `BetaManagedAgentsAgentToolset20260401 object`

      - `BetaManagedAgentsMCPToolset object`

      - `BetaManagedAgentsCustomTool object`

        A custom tool as returned in API responses.

      - `BetaManagedAgentsMemoryToolset20261030 object`

        The memory toolset of an agent, with every default filled in.

    - `version: number`

      Version of the agent the session was created from.

      format: int32

  - `archived_at: string or null`

    When the session was archived. Null if not archived.

    format: date-time

  - `budget: BetaManagedAgentsBudgetLimit or null`

    The session's enforced spend ceiling, or null when no budget is set. The field can also be absent, which likewise means no budget.

    - `type: "limit"`

    - `max_list_cost: BetaMonetaryAmount`

      Maximum list cost the session may accrue. List price is used regardless of any negotiated discount, so the cap triggers at or before the point where the actual charge reaches this amount.

      - `amount: string`

        Amount in minor units of the currency, as an integer decimal string with no leading zeros: "2500" is $25.00 and "50" is fifty cents. The value is a string rather than a number so that no floating-point rounding is ever applied.

        maxLength: 19, pattern: ^(0|[1-9]\d*)$

      - `currency: BetaCurrency`

        Uppercase ISO-4217 currency code. `USD` is the only currency currently supported; the accepted set is closed and grows only when a new currency is priced.

  - `created_at: string`

    When the session was created.

    format: date-time

  - `created_by: BetaManagedAgentsCallerIdentity or null`

    The caller that created the session. Null when no creator was recorded.

    - `BetaManagedAgentsPersonActor object`

      A person who signed in through an identity provider.

      - `type: "person_actor"`

      - `issuer: string`

        The person's identity provider.

        maxLength: 512

      - `subject: string`

        The person's subject at that identity provider.

        maxLength: 1024

    - `BetaManagedAgentsRoleActor object`

      An IAM role.

      - `type: "role_actor"`

      - `arn: string`

        The IAM role's ARN.

        maxLength: 768

      - `role_id: string`

        The IAM role's unique ID.

        maxLength: 128

    - `BetaManagedAgentsIAMUserActor object`

      An IAM user.

      - `type: "iam_user_actor"`

      - `arn: string`

        The IAM user's ARN at the time of the request. Renaming the user changes its ARN but not its ID.

        maxLength: 768

      - `iam_user_id: string`

        The IAM user's unique ID.

        maxLength: 128

    - `BetaManagedAgentsRootUserActor object`

      The root user of an AWS account.

      - `type: "root_user_actor"`

      - `arn: string`

        The root user's ARN.

        maxLength: 768

  - `environment_id: string`

    ARN of the sandbox where the session's built-in tools run.

  - `metadata: map[string]`

    Arbitrary key-value metadata.

  - `outcome_evaluations: array of BetaManagedAgentsOutcomeEvaluationResource`

    Per-outcome evaluation state. Amazon Bedrock does not support outcomes, so the list is empty unless the session already holds one.

    - `type: "outcome_evaluation"`

    - `completed_at: string or null`

      When the outcome reached a terminal result. Null while `pending`/`running`/`evaluating`.

      format: date-time

    - `description: string`

      What the agent should produce.

    - `explanation: string or null`

      The grader's verdict text from the most recent evaluation. For `satisfied`, it explains why the criteria are met; for `needs_revision` (intermediate), what is missing; for `failed`, why the outcome is unrecoverable.

    - `iteration: number`

      0-indexed revision cycle the outcome is currently on.

      format: int32

    - `outcome_id: string`

      Server-generated `outc_` ID for this outcome.

    - `result: string`

      Current evaluation state. `pending` before the agent begins work; `running` while producing or revising; `evaluating` while the grader scores; `satisfied`/`max_iterations_reached`/`failed`/`interrupted` are terminal.

  - `resource_arn: string or null`

    ARN of the session itself, not of an IAM role. It never changes. Null for a session that was created without one.

    maxLength: 512

  - `resources: array of BetaManagedAgentsBedrockSessionResource`

    Resources of the session's sandbox. They cannot be changed after the session is created.

    - `BetaManagedAgentsBedrockMemoryStoreResource object`

      A memory store attached to an agent session on Amazon Bedrock. `name` and `description` are copied from the memory store when the session is created.

      - `type: "memory_store"`

      - `id: string`

        Unique identifier of the resource.

        pattern: ^sesrsc_(local_)?01[1-9A-HJ-NP-Za-km-z]{22}$

      - `access: "read_write" or "read_only"`

        Access mode for the store. `read_write` if the request didn't set it.

        - `"read_write"`

        - `"read_only"`

      - `created_at: string`

        When the resource was created.

        format: date-time

      - `description: string`

        Description of the memory store when the session was created. Empty string when the store has none.

      - `instructions: string or null`

        Per-attachment guidance for the agent on how to use this store. Null if unset.

      - `memory_store_id: string`

        ID of the attached memory store (`memstore_...`).

      - `name: string`

        Display name of the memory store when the session was created.

      - `updated_at: string`

        When the resource was last updated.

        format: date-time

    - `BetaManagedAgentsS3MountResource object`

      An S3 folder mounted into the session's sandbox.

      - `type: "s3_mount"`

      - `id: string`

        Unique identifier of the resource.

        pattern: ^sesrsc_(local_)?01[1-9A-HJ-NP-Za-km-z]{22}$

      - `created_at: string`

        When the resource was created.

        format: date-time

      - `description: string or null`

        What the folder holds. Null if unset.

      - `instructions: string or null`

        How the agent should use the folder. Null if unset.

      - `is_output: boolean`

        Whether the agent writes finished work here.

      - `mount_as: "read_write" or "read_only"`

        The mode the folder is mounted in each time the sandbox starts, as set when the session was created. It does not report the folder's current mode.

        - `"read_write"`

        - `"read_only"`

      - `mount_path: string`

        Where the folder is mounted in the sandbox.

      - `region: string`

        AWS Region of the bucket.

      - `s3_uri: string`

        The S3 folder, with `{session_id}` filled in and exactly one trailing `/`.

      - `updated_at: string`

        When the resource was last updated.

        format: date-time

    - `BetaManagedAgentsS3ObjectResource object`

      One S3 object copied into the session's sandbox.

      - `type: "s3_object"`

      - `id: string`

        Unique identifier of the resource.

        pattern: ^sesrsc_(local_)?01[1-9A-HJ-NP-Za-km-z]{22}$

      - `created_at: string`

        When the resource was created.

        format: date-time

      - `description: string or null`

        What the file holds. Null if unset.

      - `instructions: string or null`

        How the agent should use the file. Null if unset.

      - `mount_path: string`

        Full path of the copied file in the sandbox.

      - `region: string`

        AWS Region of the bucket.

      - `s3_uri: string`

        The S3 object, with `{session_id}` filled in.

      - `updated_at: string`

        When the resource was last updated.

        format: date-time

    - `BetaManagedAgentsSandboxPathResource object`

      A folder or file that the session's sandbox already holds.

      - `type: "sandbox_path"`

      - `id: string`

        Unique identifier of the resource.

        pattern: ^sesrsc_(local_)?01[1-9A-HJ-NP-Za-km-z]{22}$

      - `created_at: string`

        When the resource was created.

        format: date-time

      - `description: string or null`

        What the path holds. Null if unset.

      - `instructions: string or null`

        How the agent should use the path. Null if unset.

      - `is_output: boolean`

        Whether the agent writes finished work here.

      - `path: string`

        Absolute path of the folder or file.

      - `updated_at: string`

        When the resource was last updated.

        format: date-time

  - `stats: BetaManagedAgentsSessionStats`

    Timing statistics for the session.

    - `active_seconds: optional number`

      Cumulative time in seconds spent in `running` status, summed over each thread's own active time. Excludes idle time.

      format: double

    - `duration_seconds: optional number`

      Elapsed time in seconds since the session was created. For terminated sessions, frozen at the final update.

      format: double

  - `status: "rescheduling" or "running" or "idle" or "terminated"`

    Current status of the session.

    - `"rescheduling"`

      A transient error occurred and the session is retrying automatically.

    - `"running"`

      Agent is actively executing.

    - `"idle"`

      Agent is waiting for input, including user messages or tool confirmations. Sessions start in idle.

    - `"terminated"`

      Session has ended, due to either an error or completion.

  - `title: string or null`

    Human-readable session title. Null until set.

  - `updated_at: string`

    When the session was last updated.

    format: date-time

  - `usage: BetaManagedAgentsSessionUsage`

    Cumulative usage for the session: tokens, active time, list cost, and server tool requests.

    - `active_seconds: optional number`

      Cumulative time in seconds during which the session had at least one thread in `running` status. Overlapping activity from concurrent threads is counted once, unlike `stats.active_seconds`, which sums each thread's own active time. This is the duration the session's runtime cost is priced on.

      format: double

    - `cache_creation: optional BetaManagedAgentsCacheCreationUsage`

      Tokens used to create prompt cache entries, broken down by cache TTL.

      - `ephemeral_1h_input_tokens: optional number`

        Tokens used to create 1-hour ephemeral cache entries.

        format: int64

      - `ephemeral_5m_input_tokens: optional number`

        Tokens used to create 5-minute ephemeral cache entries.

        format: int64

    - `cache_read_input_tokens: optional number`

      Total tokens read from the prompt cache.

      format: int64

    - `input_tokens: optional number`

      Total input tokens consumed across all turns.

      format: int64

    - `list_cost: optional BetaMonetaryAmount or null`

      Cumulative list cost of the session across all turns, priced at public list rates. Absent until cost tracking is available for the session.

    - `output_tokens: optional number`

      Total output tokens generated across all turns.

      format: int64

    - `server_tool_use: optional BetaManagedAgentsServerToolUsage or null`

      Cumulative server-executed tool usage across all turns. Absent until server-tool tracking is available for the session.

      - `web_fetch_requests: optional number`

        Number of server-executed web fetch requests.

        format: int32

      - `web_search_requests: optional number`

        Number of server-executed web search requests.

        format: int32

  - `working_directory: string`

    Absolute path in the sandbox where the session's built-in tools start.

  - `execution_identity: optional BetaManagedAgentsBedrockExecutionIdentity or null`

    The IAM role that the session runs as, returned as an object: `{"type": "aws_role", "role_arn": "<role ARN>"}`. The role is set when the session is created and does not change. It is not the execution role of the sandbox that `environment_id` names. This field is null only for a session that was stored with no role; no request can create such a session.

    - `BetaManagedAgentsAWSRoleExecutionIdentity object`

      An AWS IAM role principal as returned in API responses.

      - `type: "aws_role"`

      - `role_arn: string`

        The IAM role's ARN.
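
The two `active_seconds` fields differ only when threads run at the same time. The following is a minimal sketch of the two counting rules as described above, not the service's accounting code. The `start end` input format, the sample intervals, and the function names `sum_active` and `union_active` are hypothetical.

```bash
# Hypothetical input: one "start end" pair (in seconds) per line,
# one line for each interval a thread spent in `running` status.

# Rule described for stats.active_seconds: add up every interval's length.
sum_active() {
  awk '{ total += $2 - $1 } END { print total + 0 }'
}

# Rule described for usage.active_seconds: merge overlapping intervals first,
# so concurrent activity is counted once.
union_active() {
  sort -n -k1,1 | awk '
    NR == 1 { s = $1; e = $2; next }          # open the first merged span
    $1 <= e { if ($2 > e) e = $2; next }      # overlap: extend the span
    { total += e - s; s = $1; e = $2 }        # gap: close it, open a new one
    END { if (NR) total += e - s; print total + 0 }'
}

# Hypothetical data: two threads overlap from second 5 to second 10.
printf '0 10\n5 20\n30 35\n' | sum_active     # prints 30
printf '0 10\n5 20\n30 35\n' | union_active   # prints 25
```

In this sample the 5 overlapping seconds count twice in the sum and once in the merged total, which is the quantity that runtime cost is priced on.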

## Example

```bash
# --aws-sigv4 requires curl 7.75.0 or later.
curl "https://bedrock.${AWS_REGION}.amazonaws.com/anthropic/v1/sessions" \
    -H 'Content-Type: application/json' \
    -H 'anthropic-version: 2026-10-21' \
    -H 'anthropic-beta: managed-agents-2026-04-01' \
    --aws-sigv4 "aws:amz:$AWS_REGION:bedrock" \
    --user "$AWS_ACCESS_KEY_ID:$AWS_SECRET_ACCESS_KEY" \
    -H "x-amz-security-token: $AWS_SESSION_TOKEN" \
    -d '{
          "agent": "agent_011CZkYpogX7uDKUyvBTophP",
          "environment_id": "arn:aws:bedrock-agentcore:us-east-1:111122223333:runtime/example-sandbox-a1b2c3d4e5",
          "execution_identity": {
            "role_arn": "arn:aws:iam::111122223333:role/ExampleRole",
            "type": "aws_role"
          },
          "initial_events": [
            {
              "content": [
                {
                  "text": "Summarize claim 2291.",
                  "type": "text"
                }
              ],
              "type": "user.message"
            }
          ],
          "resources": [
            {
              "mount_as": "read_write",
              "mount_path": "/mnt/outputs",
              "region": "us-east-1",
              "s3_uri": "s3://acme-agents/outputs/{session_id}/",
              "type": "s3_mount",
              "description": "The finished claim report",
              "is_output": true
            }
          ],
          "title": "Claim 2291"
        }'
```
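
For scripts, the same request can be wrapped in a function. This is a minimal sketch, assuming curl 7.76.0 or later (for `--fail-with-body`) and a JSON body saved to a file. It sends the `x-amz-security-token` header only when a session token is set, because only temporary AWS credentials have one. The name `create_session` and its file argument are hypothetical.

```bash
# Hypothetical helper: create_session <path to JSON request body>
create_session() {
  local body_file="$1"

  # Collect the headers and SigV4 options from the request above.
  set -- -H 'Content-Type: application/json' \
    -H 'anthropic-version: 2026-10-21' \
    -H 'anthropic-beta: managed-agents-2026-04-01' \
    --aws-sigv4 "aws:amz:${AWS_REGION}:bedrock" \
    --user "${AWS_ACCESS_KEY_ID}:${AWS_SECRET_ACCESS_KEY}"

  # Temporary credentials carry a session token; long-term keys do not.
  if [ -n "${AWS_SESSION_TOKEN:-}" ]; then
    set -- "$@" -H "x-amz-security-token: ${AWS_SESSION_TOKEN}"
  fi

  # --fail-with-body exits nonzero on HTTP 400 and above but still prints the body.
  # --data-binary sends the file unchanged and makes the request a POST.
  curl --silent --show-error --fail-with-body "$@" \
    --data-binary "@${body_file}" \
    "https://bedrock.${AWS_REGION}.amazonaws.com/anthropic/v1/sessions"
}
```

A call might look like `create_session session.json > response.json`, with both file names hypothetical. The sketch leaves out automatic retries on purpose, on the cautious assumption that repeating the request could create a second session.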

### Response (200)

```json
{
  "id": "sesn_011CZkZAtmR3yMPDzynEDxu7",
  "agent": {
    "id": "agent_011CZkYpogX7uDKUyvBTophP",
    "description": "A general-purpose starter agent.",
    "mcp_servers": [],
    "model": {
      "id": "us.anthropic.claude-sonnet-5-5",
      "effort": {
        "type": "low"
      },
      "inference_geo": "inference_geo",
      "speed": "standard"
    },
    "multiagent": null,
    "name": "My First Agent",
    "skills": [
      {
        "path": "/opt/company-skills",
        "type": "sandbox_path"
      }
    ],
    "system": "You are a general-purpose agent that can research, write code, run commands, and use connected tools to complete the user's task end to end.",
    "tools": [
      {
        "configs": [],
        "default_config": {
          "enabled": true,
          "permission_policy": {
            "type": "always_ask"
          }
        },
        "type": "agent_toolset_20260401"
      }
    ],
    "type": "agent",
    "version": 1
  },
  "archived_at": null,
  "budget": null,
  "created_at": "2026-03-15T10:00:00Z",
  "created_by": {
    "arn": "arn:aws:iam::111122223333:role/ExampleRole",
    "role_id": "AROAEXAMPLEID",
    "type": "role_actor"
  },
  "environment_id": "arn:aws:bedrock-agentcore:us-east-1:111122223333:runtime/example-sandbox-a1b2c3d4e5",
  "metadata": {
    "foo": "bar"
  },
  "outcome_evaluations": [],
  "resource_arn": null,
  "resources": [
    {
      "id": "sesrsc_011CZkZB2nPq8yVxKdE4wQ1b",
      "created_at": "2026-03-15T10:00:00Z",
      "description": "The finished claim report",
      "instructions": null,
      "is_output": true,
      "mount_as": "read_write",
      "mount_path": "/mnt/outputs",
      "region": "us-east-1",
      "s3_uri": "s3://acme-agents/outputs/sesn_011CZkZAtmR3yMPDzynEDxu7/",
      "type": "s3_mount",
      "updated_at": "2026-03-15T10:00:00Z"
    }
  ],
  "stats": {
    "active_seconds": 0,
    "duration_seconds": 0
  },
  "status": "idle",
  "title": "Claim 2291",
  "type": "session",
  "updated_at": "2026-03-15T10:00:00Z",
  "usage": {
    "active_seconds": 0,
    "cache_creation": {
      "ephemeral_1h_input_tokens": 0,
      "ephemeral_5m_input_tokens": 0
    },
    "cache_read_input_tokens": 0,
    "input_tokens": 0,
    "list_cost": {
      "amount": "2500",
      "currency": "USD"
    },
    "output_tokens": 0,
    "server_tool_use": {
      "web_fetch_requests": 0,
      "web_search_requests": 3
    }
  },
  "working_directory": "/mnt/workspace",
  "execution_identity": {
    "role_arn": "arn:aws:iam::111122223333:role/ExampleRole",
    "type": "aws_role"
  }
}
```
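
A client typically branches on the `status` field of this response. The following is a minimal sketch of one way to map the four documented values to a next step. The function name `next_step` and the action labels it prints are hypothetical and are not part of the API.

```bash
# Hypothetical helper: map a session status to a client-side action label.
next_step() {
  case "$1" in
    running|rescheduling)
      # The agent is executing, or the session is retrying on its own.
      echo "wait" ;;
    idle)
      # The agent is waiting for a user message or a tool confirmation.
      echo "send-input" ;;
    terminated)
      # The status alone does not say whether this was an error or a completion.
      echo "stop" ;;
    *)
      # Assumption: treat any undocumented value as an error.
      echo "unknown status: $1" >&2
      return 1 ;;
  esac
}

next_step idle   # prints send-input
```

With the response saved to a hypothetical `response.json` and `jq` installed, the call could be `next_step "$(jq -r '.status' response.json)"`. For a session with an S3 resource, as in this example, a 200 response does not confirm that the sandbox started, so also check for `session.error` events, and do not resend messages already accepted in `initial_events`.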