---
title: Create Session
url: https://platform.claude.com/docs/en/api/beta/sessions/create
---

# Create Session

See the [Amazon Bedrock version](/docs/en/api/http/beta/bedrock/sessions/create.md) of this page.

**POST** `/v1/sessions`

Creates a session for the specified agent.
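
A minimal sketch of how this request can be assembled with the Python standard library. `agent_example`, `env_example`, and `build_create_session_request` are hypothetical names. The body sets the two required fields, `agent` and `environment_id`.

```python
import json
import os
import urllib.request

BASE_URL = "https://api.anthropic.com"


def build_create_session_request(body: dict, api_key: str) -> urllib.request.Request:
    """Hypothetical helper: builds, but does not send, POST /v1/sessions."""
    return urllib.request.Request(
        f"{BASE_URL}/v1/sessions",
        data=json.dumps(body).encode("utf-8"),
        headers={
            "content-type": "application/json",
            "Authorization": f"Bearer {api_key}",
            "anthropic-version": "2026-10-21",
            "anthropic-beta": "managed-agents-2026-04-01",  # required for this endpoint
        },
        method="POST",
    )


request = build_create_session_request(
    {
        "agent": "agent_example",  # hypothetical agent ID
        "environment_id": "env_example",  # hypothetical environment ID
    },
    os.environ.get("ANTHROPIC_API_KEY", "placeholder-key"),
)
```

Passing `request` to `urllib.request.urlopen` would send it.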

## Headers

- `"anthropic-version": optional string`

  The version of the Claude API you want to use.

  Read more about [versioning and our version history](https://platform.claude.com/docs/en/api/versioning?sdk=http).

- `"anthropic-beta": optional array of AnthropicBeta`

  This endpoint is in beta: requests must send `managed-agents-2026-04-01` in this header.

  - `string`

  - `"computer-use-2024-10-22"`

  - `"computer-use-2025-01-24"`

  - `"output-128k-2025-02-19"`

  - `"mcp-client-2025-04-04"`

  - `"mcp-client-2025-11-20"`

  - `"dev-full-thinking-2025-05-14"`

  - `"interleaved-thinking-2025-05-14"`

  - `"code-execution-2025-05-22"`

  - `"context-1m-2025-08-07"`

  - `"context-management-2025-06-27"`

  - `"model-context-window-exceeded-2025-08-26"`

  - `"fast-mode-2026-02-01"`

  - `"output-300k-2026-03-24"`

  - `"user-profiles-2026-03-24"`

  - `"user-profiles-2026-08-18"`

  - `"user-profiles-2026-09-04"`

  - `"advisor-tool-2026-03-01"`

  - `"managed-agents-2026-04-01"`

  - `"dreaming-2026-04-21"`

  - `"thinking-token-count-2026-05-13"`

  - `"server-side-fallback-2026-06-01"`

  - `"server-side-fallback-2026-07-01"`

  - `"fallback-credit-2026-06-01"`

  - `"fallback-credit-2026-07-01"`

  - `"agent-memory-2026-07-22"`

  - `"mid-conversation-tool-changes-2026-07-01"`

  - `"compact-2026-01-12"`

  - `"computer-use-2025-11-24"`

  - `"mcp-tunnels-2026-06-22"`

  - `"structured-outputs-2025-11-13"`

  - `"task-budgets-2026-03-13"`

  - `"thinking-display-updates-2026-08-18"`

  - `"mid-conversation-output-config-2026-07-01"`

  - `"thinking-binding-controls-2026-08-01"`

  - `"mid-conversation-system-clear-at-2026-08-21"`

  - `"compact-2026-09-04"`

  - `"inline-tools-2026-09-15"`

  - `"mcp-client-2026-09-15"`

  - `"ce-plugins-2026-09-01"`

  - `"spend-limit-reads-2026-09-26"`

  - `"telemetry-destinations-2026-08-11"`

  - `"webhooks-2026-10-07"`

  - `"admin-user-sign-out-2026-10-08"`

  - `"message-threads-2026-08-12"`

  - `"analytics-usage-cost-2026-08-24"`

  - `"experimental-claude-tag-2026-10-21"`

  - `"admin-ip-allowlist-2026-10-22"`

  - `"ce-claude-code-managed-settings-2026-10-06"`

  - `"ce-connectors-2026-09-16"`

  - `"ce-project-tags-2026-10-09"`

  - `"efs-2026-10-01"`

  - `"google-managed-data-controls-2026-09-01"`

  - `"mcp-client-2026-11-21"`

  - `"platform-efs-attestation-2026-11-05"`

  - `"resumption-2026-10-08"`

  - `"thinking-display-titles-2026-12-01"`

  - `"user-profiles-billing-2026-10-01"`

- `"anthropic-workspace-id": optional string`

  Optional header to select the Workspace for this request. The value is a Workspace ID (for example, `wrkspc_011CZkZaBF1tNoB5wlCeusgy`).

  Only needed for credentials that can act on more than one Workspace. A credential that belongs to a specific Workspace may omit it; if sent, it must match that Workspace.
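
The header rules above can be sketched as a small builder that always sends the required beta and adds the optional headers only when a value is given. It assumes that several betas are sent as one comma-separated `anthropic-beta` value; `session_headers` is a hypothetical helper, not part of any SDK.

```python
from typing import Iterable, Optional

REQUIRED_BETA = "managed-agents-2026-04-01"


def session_headers(
    extra_betas: Iterable[str] = (),
    version: Optional[str] = None,
    workspace_id: Optional[str] = None,
) -> dict:
    """Hypothetical helper: returns the headers described on this page."""
    # dict.fromkeys drops duplicates while keeping the required beta first.
    betas = list(dict.fromkeys([REQUIRED_BETA, *extra_betas]))
    # Assumption: multiple betas are joined with commas in a single header.
    headers = {"anthropic-beta": ",".join(betas)}
    if version is not None:
        headers["anthropic-version"] = version
    # Only needed for credentials that can act on more than one Workspace.
    if workspace_id is not None:
        headers["anthropic-workspace-id"] = workspace_id
    return headers


headers = session_headers(
    extra_betas=["agent-memory-2026-07-22", REQUIRED_BETA],
    workspace_id="wrkspc_011CZkZaBF1tNoB5wlCeusgy",
)
```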

## Body parameters
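
The `agent` parameter takes one of three shapes. As a rough orientation before the field list, this sketch shows one value of each shape; the ID `agent_example`, the version number, and the system prompt are hypothetical placeholders.

```python
import json

AGENT_ID = "agent_example"  # hypothetical agent ID

# 1. ID string: the session is pinned to the agent's latest version.
short_form = {"agent": AGENT_ID}

# 2. Agent object: selects a specific version (at least 1; omit it for the latest).
pinned = {"agent": {"type": "agent", "id": AGENT_ID, "version": 3}}

# 3. Agent with overrides: replaces selected fields without changing the agent resource.
with_overrides = {
    "agent": {
        "type": "agent_with_overrides",
        "id": AGENT_ID,
        "model": "claude-opus-5-5",
        "system": "Answer in one paragraph.",  # hypothetical prompt
    }
}

# Each dict serializes to a JSON request body fragment.
payloads = [json.dumps(body) for body in (short_form, pinned, with_overrides)]
```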

- `agent: string or BetaManagedAgentsAgentParams or BetaManagedAgentsAgentWithOverridesParams`

  Agent identifier. Accepts the `agent` ID string, which pins the latest version for the session; an `agent` object with an `id` and an optional `version`; or an `agent_with_overrides` object that also replaces selected configuration fields.

  - `string`

  - `BetaManagedAgentsAgentParams object`

    Specification for an agent. Provide a specific `version`, or use the short form `agent="agent_id"` for the most recent version.

    - `type: "agent"`

    - `id: string`

      The `agent` ID.

      minLength: 1, maxLength: 128

    - `version: optional number`

      The specific `agent` version to use. Omit to use the latest version. Must be at least 1 if specified.

      format: int32

  - `BetaManagedAgentsAgentWithOverridesParams object`

    Reference to an `agent` plus optional configuration overrides. Each provided field replaces the agent's value for this session; the agent resource itself is unchanged.

    - `type: "agent_with_overrides"`

    - `id: string`

      The `agent` ID.

      minLength: 1, maxLength: 128

    - `mcp_servers: optional array of BetaManagedAgentsURLMCPServerParams`

      Replacement MCP server list. The provided array fully replaces the agent's MCP servers. Send an empty array to clear them; omit the field to preserve them.

      - `type: "url"`

      - `name: string`

        Unique name for this server, referenced by `mcp_toolset` configurations. 1-255 characters.

        minLength: 1, maxLength: 255

      - `url: string`

        Endpoint URL for the MCP server.

        maxLength: 2048

    - `model: optional BetaManagedAgentsModel or BetaManagedAgentsModelConfigParams`

      Replacement model. Accepts the model string, e.g. `claude-opus-5-5`, or a `model_config` object. Omit to use the agent's model.

      - `BetaManagedAgentsModel = "claude-opus-5-6" or "claude-sonnet-5-6" or "claude-fable-5-2" or 15 more or string`

        The model that will power your agent.

        See [models](https://docs.anthropic.com/en/docs/models-overview) for additional details and options.

        - `"claude-opus-5-6"`

          Powerful intelligence for coding, knowledge work, and long-running agents

        - `"claude-sonnet-5-6"`

          Efficient model for coding and agents

        - `"claude-fable-5-2"`

          Built for the most ambitious work in coding, enterprise workflows, and the sciences

        - `"claude-haiku-5-5"`

          Fastest model for high-volume, real-time tasks

        - `"claude-sonnet-5-5"`

          Efficient model for coding and agents

        - `"claude-opus-5-5"`

          Powerful intelligence for coding, knowledge work, and long-running agents

        - `"claude-fable-5-1"`

          Frontier intelligence for ambitious tasks across coding, scientific discovery, and enterprise workflows

        - `"claude-sonnet-5"`

          Efficient model for coding and agents

        - `"claude-fable-5"`

          Next generation of intelligence for the hardest knowledge work and coding problems

        - `"claude-opus-5"`

          Powerful intelligence for long-running agents and coding

        - `"claude-opus-4-8"`

          Powerful intelligence for long-running agents and coding

        - `"claude-opus-4-7"`

          Powerful intelligence for long-running agents and coding

        - `"claude-opus-4-6"`

          Powerful intelligence for long-running agents and coding

        - `"claude-sonnet-4-6"`

          Best combination of speed and intelligence

        - `"claude-haiku-4-5"`

        - `"claude-haiku-4-5-20251001"`

        - `"claude-opus-4-5"`

          **Deprecated**: Will reach end-of-life on January 22, 2027. Please migrate to `claude-opus-5-5`. See [model deprecations](https://docs.anthropic.com/en/docs/resources/model-deprecations) for more information.

          Powerful intelligence for long-running agents and coding

        - `"claude-opus-4-5-20251101"`

          **Deprecated**: Will reach end-of-life on January 22, 2027. Please migrate to `claude-opus-5-5`. See [model deprecations](https://docs.anthropic.com/en/docs/resources/model-deprecations) for more information.

          Powerful intelligence for long-running agents and coding

        - `string`

      - `BetaManagedAgentsModelConfigParams object`

        An object that provides additional control over how the model is used.

        - `id: BetaManagedAgentsModel`

          The model that will power your agent.

          See [models](https://docs.anthropic.com/en/docs/models-overview) for additional details and options.

        - `effort: optional "low" or "medium" or "high" or 2 more or BetaManagedAgentsEffortLow or BetaManagedAgentsEffortMedium or 3 more or null`

          How hard Claude works on each inference call. Accepts a bare level string (`"high"`) or `{"type": "high"}`. On create, omitting it resolves the per-model default; on update, omitting it leaves the stored value unchanged.

          - `"low"`

            Low effort. Favors latency over reasoning depth.

          - `"medium"`

            Medium effort. Balances latency and reasoning depth.

          - `"high"`

            High effort. Favors reasoning depth.

          - `"xhigh"`

            Extra-high effort. Not all models accept this level.

          - `"max"`

            Maximum effort. Favors reasoning depth over latency.

          - `BetaManagedAgentsEffortLow object`

            Low effort. Favors latency over reasoning depth.

            - `type: "low"`

          - `BetaManagedAgentsEffortMedium object`

            Medium effort. Balances latency and reasoning depth.

            - `type: "medium"`

          - `BetaManagedAgentsEffortHigh object`

            High effort. Favors reasoning depth.

            - `type: "high"`

          - `BetaManagedAgentsEffortXHigh object`

            Extra-high effort. Not all models accept this level.

            - `type: "xhigh"`

          - `BetaManagedAgentsEffortMax object`

            Maximum effort. Favors reasoning depth over latency.

            - `type: "max"`

        - `inference_geo: optional string or null`

          Geographic region for model inference. When unset, requests fall back to the workspace's `default_inference_geo`. On update, `model` is replaced as a whole object, so omitting `inference_geo` clears it.

        - `speed: optional "standard" or "fast" or null`

          Inference speed mode. `fast` provides significantly faster output token generation at premium pricing. Defaults to `standard`. Not all models support `fast`; invalid combinations are rejected at create time.

          - `"standard"`

          - `"fast"`

    - `skills: optional array of BetaManagedAgentsSkillParams`

      Replacement skill list. The provided array fully replaces the agent's skills. Send an empty array to clear them; omit the field to preserve them.

      - `BetaManagedAgentsAnthropicSkillParams object`

        An Anthropic-managed skill.

        - `type: "anthropic"`

        - `skill_id: string`

          Identifier of the Anthropic skill (e.g., "xlsx").

          minLength: 1, maxLength: 64

        - `version: optional string or null`

          Version to pin. Defaults to latest if omitted.

          minLength: 1, maxLength: 64

      - `BetaManagedAgentsCustomSkillParams object`

        A user-created custom skill.

        - `type: "custom"`

        - `skill_id: string`

          Tagged ID of the custom skill (e.g., "skill_01XJ5...").

          minLength: 1, maxLength: 64

        - `version: optional string or null`

          Version to pin. Defaults to latest if omitted.

          minLength: 1, maxLength: 64

    - `system: optional string or null`

      Replacement system prompt. Up to 400,000 bytes of UTF-8 text. Set to `null` to clear the agent's system prompt; omit to preserve it.

    - `tools: optional array of BetaManagedAgentsAgentToolset20260401Params or BetaManagedAgentsMCPToolsetParams or BetaManagedAgentsCustomToolParams`

      Replacement tool list. The provided array fully replaces the agent's tool configuration. Send an empty array to clear it; omit the field to preserve it.

      - `BetaManagedAgentsAgentToolset20260401Params object`

        Configuration for built-in agent tools. Use this to enable or disable groups of tools available to the agent.

        - `type: "agent_toolset_20260401"`

        - `configs: optional array of BetaManagedAgentsAgentToolConfigParams`

          Per-tool configuration overrides.

          - `BetaManagedAgentsBashToolConfigParams object`

            Configuration override for the bash tool.

            - `type: optional "bash"`

            - `name: "bash"`

              Must be "bash".

            - `enabled: optional boolean or null`

              Whether this tool is enabled and available to Claude. Overrides the `default_config` setting.

            - `permission_policy: optional BetaManagedAgentsAlwaysAllowPolicy or BetaManagedAgentsAlwaysAskPolicy or BetaManagedAgentsAutoPolicy or null`

              Permission policy for this tool. Controls whether tool calls are auto-approved or require confirmation.

              - `BetaManagedAgentsAlwaysAllowPolicy object`

                Tool calls are automatically approved without user confirmation.

                - `type: "always_allow"`

              - `BetaManagedAgentsAlwaysAskPolicy object`

                Tool calls require user confirmation before execution.

                - `type: "always_ask"`

              - `BetaManagedAgentsAutoPolicy object`

                The server decides each tool call individually, based on the tool, its input, and the session content so far. A call judged safe evaluates to allow, and a call judged high-risk evaluates to deny. A call the server cannot judge evaluates to ask or, for some causes (for example, when the organization is out of credits or has reached a spend limit), to deny.

                - `type: "auto"`

          - `BetaManagedAgentsEditToolConfigParams object`

            Configuration override for the edit tool.

            - `type: optional "edit"`

            - `name: "edit"`

              Must be "edit".

            - `enabled: optional boolean or null`

              Whether this tool is enabled and available to Claude. Overrides the `default_config` setting.

            - `permission_policy: optional BetaManagedAgentsAlwaysAllowPolicy or BetaManagedAgentsAlwaysAskPolicy or BetaManagedAgentsAutoPolicy or null`

              Permission policy for this tool. Controls whether tool calls are auto-approved or require confirmation.

              - `BetaManagedAgentsAlwaysAllowPolicy object`

                Tool calls are automatically approved without user confirmation.

              - `BetaManagedAgentsAlwaysAskPolicy object`

                Tool calls require user confirmation before execution.

              - `BetaManagedAgentsAutoPolicy object`

                The server decides each tool call individually, based on the tool, its input, and the session content so far. A call judged safe evaluates to allow, and a call judged high-risk evaluates to deny. A call the server cannot judge evaluates to ask or, for some causes (for example, when the organization is out of credits or has reached a spend limit), to deny.

          - `BetaManagedAgentsReadToolConfigParams object`

            Configuration override for the read tool.

            - `type: optional "read"`

            - `name: "read"`

              Must be "read".

            - `enabled: optional boolean or null`

              Whether this tool is enabled and available to Claude. Overrides the `default_config` setting.

            - `permission_policy: optional BetaManagedAgentsAlwaysAllowPolicy or BetaManagedAgentsAlwaysAskPolicy or BetaManagedAgentsAutoPolicy or null`

              Permission policy for this tool. Controls whether tool calls are auto-approved or require confirmation.

              - `BetaManagedAgentsAlwaysAllowPolicy object`

                Tool calls are automatically approved without user confirmation.

              - `BetaManagedAgentsAlwaysAskPolicy object`

                Tool calls require user confirmation before execution.

              - `BetaManagedAgentsAutoPolicy object`

                The server decides each tool call individually, based on the tool, its input, and the session content so far. A call judged safe evaluates to allow, and a call judged high-risk evaluates to deny. A call the server cannot judge evaluates to ask or, for some causes (for example, when the organization is out of credits or has reached a spend limit), to deny.

          - `BetaManagedAgentsWriteToolConfigParams object`

            Configuration override for the write tool.

            - `type: optional "write"`

            - `name: "write"`

              Must be "write".

            - `enabled: optional boolean or null`

              Whether this tool is enabled and available to Claude. Overrides the `default_config` setting.

            - `permission_policy: optional BetaManagedAgentsAlwaysAllowPolicy or BetaManagedAgentsAlwaysAskPolicy or BetaManagedAgentsAutoPolicy or null`

              Permission policy for this tool. Controls whether tool calls are auto-approved or require confirmation.

              - `BetaManagedAgentsAlwaysAllowPolicy object`

                Tool calls are automatically approved without user confirmation.

              - `BetaManagedAgentsAlwaysAskPolicy object`

                Tool calls require user confirmation before execution.

              - `BetaManagedAgentsAutoPolicy object`

                The server decides each tool call individually, based on the tool, its input, and the session content so far. A call judged safe evaluates to allow, and a call judged high-risk evaluates to deny. A call the server cannot judge evaluates to ask or, for some causes (for example, when the organization is out of credits or has reached a spend limit), to deny.

          - `BetaManagedAgentsGlobToolConfigParams object`

            Configuration override for the glob tool.

            - `type: optional "glob"`

            - `name: "glob"`

              Must be "glob".

            - `enabled: optional boolean or null`

              Whether this tool is enabled and available to Claude. Overrides the `default_config` setting.

            - `permission_policy: optional BetaManagedAgentsAlwaysAllowPolicy or BetaManagedAgentsAlwaysAskPolicy or BetaManagedAgentsAutoPolicy or null`

              Permission policy for this tool. Controls whether tool calls are auto-approved or require confirmation.

              - `BetaManagedAgentsAlwaysAllowPolicy object`

                Tool calls are automatically approved without user confirmation.

              - `BetaManagedAgentsAlwaysAskPolicy object`

                Tool calls require user confirmation before execution.

              - `BetaManagedAgentsAutoPolicy object`

                The server decides each tool call individually, based on the tool, its input, and the session content so far. A call judged safe evaluates to allow, and a call judged high-risk evaluates to deny. A call the server cannot judge evaluates to ask or, for some causes (for example, when the organization is out of credits or has reached a spend limit), to deny.

          - `BetaManagedAgentsGrepToolConfigParams object`

            Configuration override for the grep tool.

            - `type: optional "grep"`

            - `name: "grep"`

              Must be "grep".

            - `enabled: optional boolean or null`

              Whether this tool is enabled and available to Claude. Overrides the `default_config` setting.

            - `permission_policy: optional BetaManagedAgentsAlwaysAllowPolicy or BetaManagedAgentsAlwaysAskPolicy or BetaManagedAgentsAutoPolicy or null`

              Permission policy for this tool. Controls whether tool calls are auto-approved or require confirmation.

              - `BetaManagedAgentsAlwaysAllowPolicy object`

                Tool calls are automatically approved without user confirmation.

              - `BetaManagedAgentsAlwaysAskPolicy object`

                Tool calls require user confirmation before execution.

              - `BetaManagedAgentsAutoPolicy object`

                The server decides each tool call individually, based on the tool, its input, and the session content so far. A call judged safe evaluates to allow, and a call judged high-risk evaluates to deny. A call the server cannot judge evaluates to ask or, for some causes (for example, when the organization is out of credits or has reached a spend limit), to deny.

          - `BetaManagedAgentsWebFetchToolConfigParams object`

            Configuration override for the web_fetch tool.

            - `type: optional "web_fetch"`

            - `name: "web_fetch"`

              Must be "web_fetch".

            - `allowed_domains: optional array of string`

              Only fetch URLs whose host is one of these domains or a subdomain of one. Each entry is a plain hostname like "docs.example.com" (no scheme, port, or path). At most 64 entries; an empty list is rejected (omit the field instead). Cannot be combined with `blocked_domains`.

            - `blocked_domains: optional array of string`

              Never fetch URLs whose host is one of these domains or a subdomain of one. Each entry is a plain hostname like "ads.example.com" (no scheme, port, or path). At most 64 entries; an empty list is rejected (omit the field instead). Cannot be combined with `allowed_domains`.

            - `enabled: optional boolean or null`

              Whether this tool is enabled and available to Claude. Overrides the `default_config` setting.

            - `max_content_tokens: optional number or null`

              Maximum number of tokens of fetched text content to include in context per call. Does not apply to binary content such as PDFs.

              format: int32

            - `permission_policy: optional BetaManagedAgentsAlwaysAllowPolicy or BetaManagedAgentsAlwaysAskPolicy or BetaManagedAgentsAutoPolicy or null`

              Permission policy for this tool. Controls whether tool calls are auto-approved or require confirmation.

              - `BetaManagedAgentsAlwaysAllowPolicy object`

                Tool calls are automatically approved without user confirmation.

              - `BetaManagedAgentsAlwaysAskPolicy object`

                Tool calls require user confirmation before execution.

              - `BetaManagedAgentsAutoPolicy object`

                The server decides each tool call individually, based on the tool, its input, and the session content so far. A call judged safe evaluates to allow, and a call judged high-risk evaluates to deny. A call the server cannot judge evaluates to ask or, for some causes (for example, when the organization is out of credits or has reached a spend limit), to deny.

            - `url_sources: optional BetaManagedAgentsWebFetchURLSourcesParams or null`

              Which sources contribute URLs the tool may fetch. Omit to allow every source.

              - `client_tool_results: optional BetaManagedAgentsWebFetchURLSourceToolFilterParams or null`

                Which custom tools' results contribute URLs that may be fetched: `"all"` (the default), `"none"`, or an `only` or `except` list. Each name in a list must be a custom tool in the same `tools` array.

                - `BetaManagedAgentsWebFetchURLSourceShorthand = "all" or "none"`

                  String form of a `url_sources` value that has no field other than its type: `"all"` means `{"type": "all"}` and `"none"` means `{"type": "none"}`.

                  - `"all"`

                  - `"none"`

                - `BetaManagedAgentsWebFetchURLSourceToolFilter = BetaManagedAgentsWebFetchURLSourceAll or BetaManagedAgentsWebFetchURLSourceNone or BetaManagedAgentsWebFetchURLSourceOnly or BetaManagedAgentsWebFetchURLSourceExcept`

                  Which tools' results contribute URLs that may be fetched.

                  - `BetaManagedAgentsWebFetchURLSourceAll object`

                    Every URL from this source may be fetched. This is the default.

                    - `type: "all"`

                  - `BetaManagedAgentsWebFetchURLSourceNone object`

                    This source contributes no URLs that may be fetched.

                    - `type: "none"`

                  - `BetaManagedAgentsWebFetchURLSourceOnly object`

                    Only the named tools' results contribute URLs that may be fetched.

                    - `type: "only"`

                    - `tools: array of BetaManagedAgentsWebFetchURLSourceToolReference`

                      The tools whose results contribute. Between 1 and 128 entries, each with a different name. An empty list is rejected; use `"none"` to exclude every tool's results.

                      - `type: "tool_reference"`

                        Must be "tool_reference".

                      - `name: string`

                        Name of the tool. Matched exactly and case-sensitively.

                        minLength: 1, maxLength: 128

                  - `BetaManagedAgentsWebFetchURLSourceExcept object`

                    Every tool's results contribute URLs that may be fetched, except the named tools' results.

                    - `type: "except"`

                    - `tools: array of BetaManagedAgentsWebFetchURLSourceToolReference`

                      The tools whose results do not contribute. Between 1 and 128 entries, each with a different name. An empty list is rejected; use `"all"` to include every tool's results.

                      - `type: "tool_reference"`

                        Must be "tool_reference".

                      - `name: string`

                        Name of the tool. Matched exactly and case-sensitively.

                        minLength: 1, maxLength: 128

              - `server_tool_results: optional BetaManagedAgentsWebFetchURLSourceToolFilterParams or null`

                Which of the `web_search` and `web_fetch` tools' results contribute URLs that may be fetched: `"all"` (the default), `"none"`, or an `only` or `except` list. Each name in a list must be `"web_search"` or `"web_fetch"`.

              - `user_input: optional BetaManagedAgentsWebFetchURLSourceUserInputParams or null`

                Whether URLs in the text of user messages may be fetched: "all" (the default) or "none".

                - `BetaManagedAgentsWebFetchURLSourceShorthand = "all" or "none"`

                  String form of a `url_sources` value that has no field other than its type: `"all"` means `{"type": "all"}` and `"none"` means `{"type": "none"}`.

                - `BetaManagedAgentsWebFetchURLSourceUserInput = BetaManagedAgentsWebFetchURLSourceAll or BetaManagedAgentsWebFetchURLSourceNone`

                  Whether URLs in the text of user messages may be fetched.

                  - `BetaManagedAgentsWebFetchURLSourceAll object`

                    Every URL from this source may be fetched. This is the default.

                  - `BetaManagedAgentsWebFetchURLSourceNone object`

                    This source contributes no URLs that may be fetched.

          - `BetaManagedAgentsWebSearchToolConfigParams object`

            Configuration override for the web_search tool.

            - `type: optional "web_search"`

            - `name: "web_search"`

              Must be "web_search".

            - `allowed_domains: optional array of string`

              Only return search results whose host is one of these domains or a subdomain of one. Each entry is a plain hostname like "docs.example.com" (no scheme or port; an optional path suffix is accepted). At most 64 entries; an empty list is rejected (omit the field instead). Cannot be combined with `blocked_domains`.

            - `blocked_domains: optional array of string`

              Never return search results whose host is one of these domains or a subdomain of one. Each entry is a plain hostname like "ads.example.com" (no scheme or port; an optional path suffix is accepted). At most 64 entries; an empty list is rejected (omit the field instead). Cannot be combined with `allowed_domains`.

            - `enabled: optional boolean or null`

              Whether this tool is enabled and available to Claude. Overrides the `default_config` setting.

            - `permission_policy: optional BetaManagedAgentsAlwaysAllowPolicy or BetaManagedAgentsAlwaysAskPolicy or BetaManagedAgentsAutoPolicy or null`

              Permission policy for this tool. Controls whether tool calls are auto-approved or require confirmation.

              - `BetaManagedAgentsAlwaysAllowPolicy object`

                Tool calls are automatically approved without user confirmation.

              - `BetaManagedAgentsAlwaysAskPolicy object`

                Tool calls require user confirmation before execution.

              - `BetaManagedAgentsAutoPolicy object`

                The server decides each tool call individually, based on the tool, its input, and the session content so far. A call judged safe evaluates to allow, and a call judged high-risk evaluates to deny. A call the server cannot judge evaluates to ask or, for some causes (for example, when the organization is out of credits or has reached a spend limit), to deny.

            - `user_location: optional BetaManagedAgentsUserLocation or null`

              Approximate user location for search result localization.

              - `type: "approximate"`

                Location precision. Only "approximate" is supported.

              - `city: optional string or null`

                City name.

                minLength: 1, maxLength: 255

              - `country: optional string or null`

                Two-letter ISO 3166-1 country code, uppercase.

                pattern: ^[A-Z]{2}$

              - `region: optional string or null`

                Region or state name.

                minLength: 1, maxLength: 255

              - `timezone: optional string or null`

                IANA timezone identifier, e.g. "America/Los_Angeles".

                minLength: 1, maxLength: 255

        - `default_config: optional BetaManagedAgentsAgentToolsetDefaultConfigParams or null`

          Default configuration applied to all tools in this set.

          - `enabled: optional boolean or null`

            Whether tools are enabled and available to Claude by default. Defaults to true if not specified.

          - `permission_policy: optional BetaManagedAgentsAlwaysAllowPolicy or BetaManagedAgentsAlwaysAskPolicy or BetaManagedAgentsAutoPolicy or null`

            Default permission policy for tools. Controls whether tool calls are auto-approved or require confirmation.

            - `BetaManagedAgentsAlwaysAllowPolicy object`

              Tool calls are automatically approved without user confirmation.

            - `BetaManagedAgentsAlwaysAskPolicy object`

              Tool calls require user confirmation before execution.

            - `BetaManagedAgentsAutoPolicy object`

              The server decides each tool call individually, based on the tool, its input, and the session content so far. A call judged safe evaluates to allow, and a call judged high-risk evaluates to deny. A call the server cannot judge evaluates to ask or, for some causes (for example, when the organization is out of credits or has reached a spend limit), to deny.

      - `BetaManagedAgentsMCPToolsetParams object`

        Configuration for tools from an MCP server defined in `mcp_servers`.

        - `type: "mcp_toolset"`

        - `mcp_server_name: string`

          Name of the MCP server. Must match a server name from the `mcp_servers` array. 1-255 characters.

          minLength: 1, maxLength: 255

        - `configs: optional array of BetaManagedAgentsMCPToolConfigParams`

          Per-tool configuration overrides.

          - `name: string`

            Name of the MCP tool to configure. 1-128 characters.

            minLength: 1, maxLength: 128

          - `enabled: optional boolean or null`

            Whether this tool is enabled. Overrides the `default_config` setting.

          - `permission_policy: optional BetaManagedAgentsAlwaysAllowPolicy or BetaManagedAgentsAlwaysAskPolicy or BetaManagedAgentsAutoPolicy or null`

            Permission policy for this tool. Overrides the `default_config` setting.

            - `BetaManagedAgentsAlwaysAllowPolicy object`

              Tool calls are automatically approved without user confirmation.

            - `BetaManagedAgentsAlwaysAskPolicy object`

              Tool calls require user confirmation before execution.

            - `BetaManagedAgentsAutoPolicy object`

              The server decides each tool call individually, based on the tool, its input, and the session content so far. A call judged safe evaluates to allow, and a call judged high-risk evaluates to deny. A call the server cannot judge evaluates to ask or, for some causes, to deny (for example, when the organization is out of credits or has reached a spend limit).

        - `default_config: optional BetaManagedAgentsMCPToolsetDefaultConfigParams or null`

          Default configuration for all tools from this server.

          - `enabled: optional boolean or null`

            Whether tools are enabled by default. Defaults to `true` if not specified.

          - `permission_policy: optional BetaManagedAgentsAlwaysAllowPolicy or BetaManagedAgentsAlwaysAskPolicy or BetaManagedAgentsAutoPolicy or null`

            Default permission policy for tools from this server.

            - `BetaManagedAgentsAlwaysAllowPolicy object`

              Tool calls are automatically approved without user confirmation.

            - `BetaManagedAgentsAlwaysAskPolicy object`

              Tool calls require user confirmation before execution.

            - `BetaManagedAgentsAutoPolicy object`

              The server decides each tool call individually, based on the tool, its input, and the session content so far. A call judged safe evaluates to allow, and a call judged high-risk evaluates to deny. A call the server cannot judge evaluates to ask or, for some causes, to deny (for example, when the organization is out of credits or has reached a spend limit).

      - `BetaManagedAgentsCustomToolParams object`

        A custom tool that is run by the API client rather than by the agent. Calls reach the client as `agent.custom_tool_use` events, and each event tells the client what to do next. The tool's `permission_policy` sets how the server decides each call: it allows the call (`always_allow`), asks for a `user.tool_confirmation` first (`always_ask`), or judges each call and then allows it, asks for confirmation, or denies it (`auto`).

        - `type: "custom"`

        - `description: string`

          Description of what the tool does, shown to the agent to help it decide when to use the tool.

          minLength: 1

        - `input_schema: BetaManagedAgentsCustomToolInputSchema`

          JSON Schema defining the expected input parameters for the tool.

          - `type: "object"`

          - `properties: optional map[unknown] or null`

          - `required: optional array of string or null`

        - `name: string`

          Unique name for the tool. 1-128 characters; letters, digits, underscores, and hyphens.

          minLength: 1, maxLength: 128, pattern: ^[a-zA-Z0-9_-]{1,128}$

        - `permission_policy: optional BetaManagedAgentsAlwaysAllowPolicy or BetaManagedAgentsAlwaysAskPolicy or BetaManagedAgentsAutoPolicy or null`

          Permission policy for this tool, evaluated by the server for each call. The decision is in `evaluated_permission` on the call's `agent.custom_tool_use` event. On allow, the client runs the tool and sends `user.custom_tool_result`. On ask, the client first answers with a `user.tool_confirmation` naming the event ID; if that confirmation allows the call, the client then runs the tool and sends `user.custom_tool_result` for the same ID. On deny, the client does not run the tool: the server itself closes the call with an error result, any result the client sends for that ID has no effect, and the agent continues. Defaults to `always_allow`.

          - `BetaManagedAgentsAlwaysAllowPolicy object`

            Tool calls are automatically approved without user confirmation.

          - `BetaManagedAgentsAlwaysAskPolicy object`

            Tool calls require user confirmation before execution.

          - `BetaManagedAgentsAutoPolicy object`

            The server decides each tool call individually, based on the tool, its input, and the session content so far. A call judged safe evaluates to allow, and a call judged high-risk evaluates to deny. A call the server cannot judge evaluates to ask or, for some causes, to deny (for example, when the organization is out of credits or has reached a spend limit).

    - `version: optional number`

      The specific `agent` version to use. Omit to use the latest version.

      format: int32

- `environment_id: string`

  ID of the `environment` defining the container configuration for this session.

  minLength: 1, maxLength: 128

- `async_tools: optional BetaManagedAgentsSessionAsyncToolsParams`

  Whether the agent can keep working and respond to messages while its tool calls run. Defaults to disabled. Supported on select models; with `enabled`, session creation fails with an error if the model does not support async tools.

  - `BetaManagedAgentsSessionAsyncToolsEnabledParams object`

    The agent can keep working while its tool calls run.

    - `type: "enabled"`

  - `BetaManagedAgentsSessionAsyncToolsDisabledParams object`

    The agent waits for the results of its tool calls before resuming work.

    - `type: "disabled"`

- `budget: optional BetaManagedAgentsBudgetLimit`

  Enforced spend ceiling for the session. Omit to create an uncapped session. Every model the session can run (the agent's model and each callable agent's model) must have a public list price, or the request is rejected with reason `model_not_budgetable`.

  - `type: "limit"`

  - `max_list_cost: BetaMonetaryAmount`

    Maximum list cost the session may accrue. List price is used regardless of any negotiated discount, so the cap triggers when the actual charge reaches this amount or earlier.

    - `amount: string`

      Amount in minor units of the currency, as an integer decimal string with no leading zeros: in USD, "2500" is $25.00 and "50" is fifty cents. The value is a string rather than a number so that no floating-point rounding is ever applied.

      maxLength: 19, pattern: ^(0|[1-9]\d*)$

    - `currency: BetaCurrency`

      Uppercase ISO 4217 currency code. Only `USD` is currently supported; the accepted set is closed and grows only when a new currency is priced.

- `initial_events: optional array of BetaManagedAgentsUserMessageEventParams or BetaManagedAgentsUserDefineOutcomeEventParams`

  Initial events to send to the `session` at creation, processed in order. Supports `user.message` and `user.define_outcome` events. Maximum 50 events.

  - `BetaManagedAgentsUserMessageEventParams object`

    Parameters for sending a user message to the session.

    - `type: "user.message"`

    - `content: array of BetaManagedAgentsTextBlock or BetaManagedAgentsImageBlock or BetaManagedAgentsDocumentBlock or BetaManagedAgentsRedactedBlock`

      Array of content blocks for the user message.

      - `BetaManagedAgentsTextBlock object`

        Regular text content.

        - `type: "text"`

        - `text: string`

          The text content.

          minLength: 1

      - `BetaManagedAgentsImageBlock object`

        Image content, specified directly as base64 data or referenced by URL or file ID.

        - `type: "image"`

        - `source: BetaManagedAgentsBase64ImageSource or BetaManagedAgentsURLImageSource or BetaManagedAgentsFileImageSource`

          The source of the image data.

          - `BetaManagedAgentsBase64ImageSource object`

            Base64-encoded image data.

            - `type: "base64"`

            - `data: string`

              Base64-encoded image data.

              minLength: 1

            - `media_type: string`

              MIME type of the image (e.g., "image/png", "image/jpeg", "image/gif", "image/webp").

              minLength: 1

          - `BetaManagedAgentsURLImageSource object`

            Image referenced by URL.

            - `type: "url"`

            - `url: string`

              URL of the image to fetch.

              minLength: 1

          - `BetaManagedAgentsFileImageSource object`

            Image referenced by file ID.

            - `type: "file"`

            - `file_id: string`

              ID of a previously uploaded file.

              minLength: 1

      - `BetaManagedAgentsDocumentBlock object`

        Document content, specified directly as base64 data or plain text, or referenced by URL or file ID.

        - `type: "document"`

        - `source: BetaManagedAgentsBase64DocumentSource or BetaManagedAgentsPlainTextDocumentSource or BetaManagedAgentsURLDocumentSource or BetaManagedAgentsFileDocumentSource`

          The source of the document data.

          - `BetaManagedAgentsBase64DocumentSource object`

            Base64-encoded document data.

            - `type: "base64"`

            - `data: string`

              Base64-encoded document data.

              minLength: 1

            - `media_type: string`

              MIME type of the document (e.g., "application/pdf").

              minLength: 1

          - `BetaManagedAgentsPlainTextDocumentSource object`

            Plain text document content.

            - `type: "text"`

            - `data: string`

              The plain text content.

              minLength: 1

            - `media_type: "text/plain"`

              MIME type of the text content. Must be "text/plain".

          - `BetaManagedAgentsURLDocumentSource object`

            Document referenced by URL.

            - `type: "url"`

            - `url: string`

              URL of the document to fetch.

              minLength: 1

          - `BetaManagedAgentsFileDocumentSource object`

            Document referenced by file ID.

            - `type: "file"`

            - `file_id: string`

              ID of a previously uploaded file.

              minLength: 1

        - `context: optional string or null`

          Additional context about the document for the model.

        - `title: optional string or null`

          The title of the document.

      - `BetaManagedAgentsRedactedBlock object`

        Placeholder for content withheld by Anthropic model policy.

        - `type: "redacted"`

  - `BetaManagedAgentsUserDefineOutcomeEventParams object`

    Parameters for defining an outcome the agent should work toward. The agent begins work on receipt.

    - `type: "user.define_outcome"`

    - `description: string`

      What the agent should produce. This is the task specification.

    - `rubric: BetaManagedAgentsFileRubricParams or BetaManagedAgentsTextRubricParams`

      How to grade the outcome. Text or file reference.

      - `BetaManagedAgentsFileRubricParams object`

        Rubric referenced by a file uploaded via the Files API.

        - `type: "file"`

        - `file_id: string`

          ID of the rubric file.

      - `BetaManagedAgentsTextRubricParams object`

        Rubric content provided inline as text.

        - `type: "text"`

        - `content: string`

          Rubric content. Plain text or Markdown; the grader treats it as freeform text. Maximum 262144 characters.

          maxLength: 262144

    - `max_iterations: optional number or null`

      Maximum number of evaluation and revision cycles before giving up. Defaults to 3; maximum 20.

      format: int32

- `metadata: optional map[string]`

  Arbitrary key-value metadata attached to the session. Maximum 16 pairs, with keys up to 64 characters and values up to 512 characters.

- `resources: optional array of BetaManagedAgentsGitHubRepositoryResourceParams or BetaManagedAgentsFileResourceParams or BetaManagedAgentsMemoryStoreResourceParam`

  Resources (e.g., repositories, files, memory stores) to mount into the session's container.

  - `BetaManagedAgentsGitHubRepositoryResourceParams object`

    Mount a GitHub repository into the session's container.

    - `type: "github_repository"`

    - `url: string`

      GitHub URL of the repository.

      minLength: 1, maxLength: 2048

    - `authorization_token: optional string`

      GitHub authorization token used to clone the repository. Required for private repositories; optional for public ones.

      minLength: 1, maxLength: 4096

    - `checkout: optional BetaManagedAgentsBranchCheckout or BetaManagedAgentsCommitCheckout or null`

      Branch or commit to check out. Defaults to the repository's default branch.

      - `BetaManagedAgentsBranchCheckout object`

        - `type: "branch"`

        - `name: string`

          Branch name to check out.

          minLength: 1, maxLength: 255

      - `BetaManagedAgentsCommitCheckout object`

        - `type: "commit"`

        - `sha: string`

          Full commit SHA to check out.

          minLength: 7, maxLength: 64, pattern: ^[0-9a-fA-F]+$

    - `mount_path: optional string or null`

      Mount path in the container. Defaults to `/workspace/<repo-name>`.

      minLength: 1, maxLength: 4096

  - `BetaManagedAgentsFileResourceParams object`

    Mount a file uploaded via the Files API into the session.

    - `type: "file"`

    - `file_id: string`

      ID of a previously uploaded file.

      minLength: 1, maxLength: 128

    - `mount_path: optional string or null`

      Mount path in the container. Defaults to `/mnt/session/uploads/<file_id>`.

      minLength: 1, maxLength: 4096

  - `BetaManagedAgentsMemoryStoreResourceParam object`

    Parameters for attaching a memory store to an agent session.

    - `type: "memory_store"`

    - `memory_store_id: string`

      The memory store ID (`memstore_...`). Must belong to the caller's organization and workspace.

      pattern: ^memstore_[a-zA-Z0-9_]+$

    - `access: optional "read_write" or "read_only" or null`

      Access mode for the mounted store. Defaults to `read_write`. `read_only` mounts the store as a read-only filesystem.

      - `"read_write"`

      - `"read_only"`

    - `instructions: optional string or null`

      Per-attachment guidance for the agent on how to use this store. Rendered into the memory section of the system prompt. Maximum 4096 characters.

      maxLength: 4096

- `title: optional string or null`

  Human-readable session title.

  maxLength: 500

- `vault_ids: optional array of string`

  Vault IDs for stored credentials the agent can use during the session.
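
The `configs` and `default_config` fields of an `mcp_toolset` combine by override. This is a minimal sketch of that precedence. The `resolve_tool` helper, the server name, and the tool names are hypothetical, and the server's own resolution logic may differ.

```python
def resolve_tool(toolset: dict, tool_name: str) -> tuple:
    """Hypothetical helper: return (enabled, permission_policy) for one MCP tool."""
    default = toolset.get("default_config", {})
    override = next(
        (c for c in toolset.get("configs", []) if c["name"] == tool_name), {}
    )

    # Per-tool value wins, then default_config, then the documented default of true.
    enabled = override.get("enabled", default.get("enabled", True))

    # Returns None when neither level sets a policy; no fallback is assumed here.
    policy = override.get("permission_policy", default.get("permission_policy"))
    return enabled, policy


toolset = {
    "type": "mcp_toolset",
    "mcp_server_name": "issue-tracker",  # hypothetical; must match mcp_servers
    "default_config": {"permission_policy": {"type": "always_ask"}},
    "configs": [  # hypothetical tool names
        {"name": "list_issues", "permission_policy": {"type": "always_allow"}},
        {"name": "delete_issue", "enabled": False},
    ],
}
```

With this configuration, `list_issues` runs without confirmation, `delete_issue` is disabled, and every other tool from the server requires confirmation.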
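
A custom tool's `permission_policy` determines what the client does when an `agent.custom_tool_use` event arrives. This sketch pairs a tool definition with the sequence of client steps for each decision, assuming `evaluated_permission` takes the string values `"allow"`, `"ask"`, and `"deny"`. The `get_order_status` tool, the `client_steps` helper, and the `run_tool` label are hypothetical, and event payloads are omitted.

```python
# Hypothetical custom tool definition.
custom_tool = {
    "type": "custom",
    "name": "get_order_status",
    "description": "Look up the shipping status of an order by its ID.",
    "input_schema": {
        "type": "object",
        "properties": {"order_id": {"type": "string"}},
        "required": ["order_id"],
    },
    "permission_policy": {"type": "auto"},
}


def client_steps(evaluated_permission: str, user_approves: bool = False) -> list:
    """Hypothetical helper: list the client's actions, in order, for one call."""
    # "run_tool" is a local label; the other strings are event types to send.
    execute = ["run_tool", "user.custom_tool_result"]

    # Assumption: the decision values are "allow", "ask", and "deny".
    if evaluated_permission == "allow":
        return execute
    if evaluated_permission == "ask":
        # The confirmation is always sent; the tool runs only if it was approved.
        return ["user.tool_confirmation"] + (execute if user_approves else [])
    if evaluated_permission == "deny":
        # The server closes the call with an error result; the client does nothing.
        return []
    raise ValueError(f"unexpected decision: {evaluated_permission!r}")
```

Branching on `evaluated_permission` rather than on the configured policy matters under `auto`, where the same tool can receive a different decision on each call.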
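
Because `budget.max_list_cost.amount` is a string of minor units, a dollar figure has to be converted without floating-point arithmetic. This is a minimal sketch using `decimal.Decimal`; the `usd_budget` helper is hypothetical.

```python
from decimal import Decimal


def usd_budget(dollars: str) -> dict:
    """Hypothetical helper: build a budget object from a dollar string."""
    cents = Decimal(dollars) * 100  # USD has 100 minor units per dollar
    if cents < 0 or cents != cents.to_integral_value():
        raise ValueError("amount must be a non-negative whole number of cents")

    amount = str(int(cents))  # int() drops leading zeros and the decimal part
    if len(amount) > 19:
        raise ValueError("amount exceeds the 19-character limit")

    return {
        "type": "limit",
        "max_list_cost": {"amount": amount, "currency": "USD"},
    }
```

For example, `usd_budget("25.00")` yields an `amount` of `"2500"`, and `usd_budget("0.50")` yields `"50"`.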
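
`initial_events` can supply context and a graded task in a single request, since events are processed in order. This sketch builds a `user.message` with an attached document followed by a `user.define_outcome`. The `define_outcome` helper, the file ID, and all text are hypothetical.

```python
def define_outcome(description: str, rubric: str, max_iterations: int = 3) -> dict:
    """Hypothetical helper: build a user.define_outcome event with an inline rubric."""
    if len(rubric) > 262144:
        raise ValueError("rubric exceeds 262144 characters")
    # The maximum of 20 is documented.
    if max_iterations > 20:
        raise ValueError("max_iterations must be at most 20")
    return {
        "type": "user.define_outcome",
        "description": description,
        "rubric": {"type": "text", "content": rubric},
        "max_iterations": max_iterations,
    }


initial_events = [
    {
        "type": "user.message",
        "content": [
            {"type": "text", "text": "The attached spec describes the feature."},
            {
                "type": "document",
                "source": {"type": "file", "file_id": "file_example"},  # hypothetical ID
                "title": "Feature spec",
            },
        ],
    },
    define_outcome(
        "A test plan covering every requirement in the spec.",
        "- Each requirement maps to at least one test case.",
        max_iterations=5,
    ),
]
```

Placing the message first means the context is already in the session when the outcome arrives and the agent begins work on it.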
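
Repository and file `resources` fall back to default mount paths when `mount_path` is omitted. This sketch predicts where each resource lands, taking `<repo-name>` from the last segment of the URL path. The `expected_mount_path` helper, the repository URL, and the IDs are hypothetical.

```python
from typing import Optional
from urllib.parse import urlparse


def expected_mount_path(resource: dict) -> Optional[str]:
    """Hypothetical helper: predict the container path for a resource."""
    if resource.get("mount_path"):
        return resource["mount_path"]
    if resource["type"] == "github_repository":
        # Take <repo-name> from the last path segment.
        name = urlparse(resource["url"]).path.rstrip("/").rsplit("/", 1)[-1]
        return f"/workspace/{name}"
    if resource["type"] == "file":
        return f"/mnt/session/uploads/{resource['file_id']}"
    return None  # memory_store resources have no mount_path parameter


resources = [  # hypothetical URL and IDs
    {
        "type": "github_repository",
        "url": "https://github.com/example-org/example-repo",
        "checkout": {"type": "branch", "name": "main"},
    },
    {"type": "file", "file_id": "file_example"},
    {
        "type": "memory_store",
        "memory_store_id": "memstore_example",
        "access": "read_only",
    },
]
```

Setting `mount_path` explicitly avoids depending on how the default is derived.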
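
The body parameters can be assembled into a request as in this minimal sketch, which also checks the `metadata` limits before sending. It uses the `https://api.anthropic.com` base URL, `Authorization: Bearer` authentication, `anthropic-version` `2026-10-21`, and a plain ID string for `agent`. The `build_request` helper and all IDs are hypothetical, and the request is built but not sent.

```python
import json
import urllib.request


def build_request(api_key: str, body: dict) -> urllib.request.Request:
    """Hypothetical helper: build (but do not send) a Create Session request."""
    metadata = body.get("metadata", {})
    if len(metadata) > 16:
        raise ValueError("metadata allows at most 16 pairs")
    if any(len(k) > 64 or len(v) > 512 for k, v in metadata.items()):
        raise ValueError("metadata key or value is too long")

    return urllib.request.Request(
        "https://api.anthropic.com/v1/sessions",
        data=json.dumps(body).encode("utf-8"),
        headers={
            "content-type": "application/json",
            "Authorization": f"Bearer {api_key}",
            "anthropic-version": "2026-10-21",
            "anthropic-beta": "managed-agents-2026-04-01",
        },
        method="POST",
    )


request = build_request(
    "YOUR_API_KEY",
    {
        "agent": "agent_example",  # hypothetical ID
        "environment_id": "env_example",  # hypothetical ID
        "title": "Nightly triage",
        "async_tools": {"type": "disabled"},
        "metadata": {"team": "platform"},
    },
)
```

Passing `request` to `urllib.request.urlopen` with real credentials and IDs would send it.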

## Returns

- `BetaManagedAgentsSession object`

  A Managed Agents `session`.

  - `type: "session"`

  - `id: string`

  - `agent: BetaManagedAgentsSessionAgent`

    Resolved `agent` definition for a `session`. Snapshot of the `agent` at `session` creation time.

    - `type: "agent"`

    - `id: string`

    - `description: string or null`

    - `execution_identity: BetaManagedAgentsExecutionIdentity`

      Execution principal snapshotted from the agent at session creation. Always present; `{"type": "service_account"}` when runs carry no customer-named principal.

      - `BetaManagedAgentsAWSRoleExecutionIdentity object`

        An AWS IAM role principal as returned in API responses.

        - `type: "aws_role"`

        - `role_arn: string`

          The IAM role's ARN.

      - `BetaManagedAgentsServiceAccountExecutionIdentity object`

        The Anthropic-managed service account as returned in API responses.

        - `type: "service_account"`

    - `mcp_servers: array of BetaManagedAgentsMCPServerURLDefinition`

      - `type: "url"`

      - `name: string`

      - `url: string`

    - `model: BetaManagedAgentsModelConfig`

      Model identifier and configuration.

      - `id: BetaManagedAgentsModel`

        The model that will power your agent.

        See [models](https://docs.anthropic.com/en/docs/models-overview) for additional details and options.

        - `"claude-opus-5-6"`

          Powerful intelligence for coding, knowledge work, and long-running agents

        - `"claude-sonnet-5-6"`

          Efficient model for coding and agents

        - `"claude-fable-5-2"`

          Built for the most ambitious work in coding, enterprise workflows, and the sciences

        - `"claude-haiku-5-5"`

          Fastest model for high-volume, real-time tasks

        - `"claude-sonnet-5-5"`

          Efficient model for coding and agents

        - `"claude-opus-5-5"`

          Powerful intelligence for coding, knowledge work, and long-running agents

        - `"claude-fable-5-1"`

          Frontier intelligence for ambitious tasks across coding, scientific discovery, and enterprise workflows

        - `"claude-sonnet-5"`

          Efficient model for coding and agents

        - `"claude-fable-5"`

          Next generation of intelligence for the hardest knowledge work and coding problems

        - `"claude-opus-5"`

          Powerful intelligence for long-running agents and coding

        - `"claude-opus-4-8"`

          Powerful intelligence for long-running agents and coding

        - `"claude-opus-4-7"`

          Powerful intelligence for long-running agents and coding

        - `"claude-opus-4-6"`

          Powerful intelligence for long-running agents and coding

        - `"claude-sonnet-4-6"`

          Best combination of speed and intelligence

        - `"claude-haiku-4-5"`

        - `"claude-haiku-4-5-20251001"`

        - `"claude-opus-4-5"`

          **Deprecated**: Will reach end-of-life on January 22, 2027. Please migrate to claude-opus-5-5. Visit https://docs.anthropic.com/en/docs/resources/model-deprecations for more information.

          Powerful intelligence for long-running agents and coding

        - `"claude-opus-4-5-20251101"`

          **Deprecated**: Will reach end-of-life on January 22, 2027. Please migrate to claude-opus-5-5. Visit https://docs.anthropic.com/en/docs/resources/model-deprecations for more information.

          Powerful intelligence for long-running agents and coding

        - `string`

      - `effort: optional BetaManagedAgentsEffortLow or BetaManagedAgentsEffortMedium or BetaManagedAgentsEffortHigh or 2 more`

        How hard Claude works on each inference call. One of `low`, `medium`, `high`, `xhigh`, `max`. Always present; resolved to the per-model default at save time when not supplied.

        - `BetaManagedAgentsEffortLow object`

          Low effort. Favors latency over reasoning depth.

          - `type: "low"`

        - `BetaManagedAgentsEffortMedium object`

          Medium effort. Balances latency and reasoning depth.

          - `type: "medium"`

        - `BetaManagedAgentsEffortHigh object`

          High effort. Favors reasoning depth.

          - `type: "high"`

        - `BetaManagedAgentsEffortXHigh object`

          Extra-high effort. Not all models accept this level.

          - `type: "xhigh"`

        - `BetaManagedAgentsEffortMax object`

          Maximum effort. Favors reasoning depth over latency.

          - `type: "max"`

      - `inference_geo: optional string`

        Geographic region for model inference. When unset, requests fall back to the workspace's `default_inference_geo`.

      - `speed: optional "standard" or "fast"`

        Inference speed mode. `fast` provides significantly faster output token generation at premium pricing. Defaults to `standard`. Not all models support `fast`; invalid combinations are rejected at create time.

        - `"standard"`

        - `"fast"`

    - `multiagent: BetaManagedAgentsSessionMultiagent or null`

      Resolved multiagent orchestration configuration. Null when the agent is single-threaded.

      - `BetaManagedAgentsSessionMultiagentCoordinator object`

        Resolved coordinator topology with full agent definitions for each roster member.

        - `type: "coordinator"`

        - `agents: array of BetaManagedAgentsSessionThreadAgent or BetaManagedAgentsAdvisor`

          Full `agent` definitions the coordinator may spawn as session threads.

          - `BetaManagedAgentsSessionThreadAgent object`

            Resolved `agent` definition for a single `session_thread`. Snapshot of the agent at thread creation time. The multiagent roster is not repeated here; read it from `Session.agent`.

            - `type: "agent"`

            - `id: string`

            - `description: string or null`

            - `execution_identity: BetaManagedAgentsExecutionIdentity`

              Execution principal snapshotted from the agent at session creation. Always present; `{"type": "service_account"}` when runs carry no customer-named principal.

            - `mcp_servers: array of BetaManagedAgentsMCPServerURLDefinition`

              - `type: "url"`

              - `name: string`

              - `url: string`

            - `model: BetaManagedAgentsModelConfig`

              Model identifier and configuration.

            - `name: string`

            - `skills: array of BetaManagedAgentsAnthropicSkill or BetaManagedAgentsCustomSkill`

              - `BetaManagedAgentsAnthropicSkill object`

                A resolved Anthropic-managed skill.

                - `type: "anthropic"`

                - `skill_id: string`

                - `version: string`

              - `BetaManagedAgentsCustomSkill object`

                A resolved user-created custom skill.

                - `type: "custom"`

                - `skill_id: string`

                - `version: string`

            - `system: string or null`

            - `tools: array of BetaManagedAgentsAgentToolset20260401 or BetaManagedAgentsMCPToolset or BetaManagedAgentsCustomTool`

              - `BetaManagedAgentsAgentToolset20260401 object`

                - `type: "agent_toolset_20260401"`

                - `configs: array of BetaManagedAgentsAgentToolConfig`

                  - `BetaManagedAgentsBashToolConfig object`

                    Configuration for the bash tool.

                    - `type: "bash"`

                    - `enabled: boolean`

                    - `name: "bash"`

                    - `permission_policy: BetaManagedAgentsAlwaysAllowPolicy or BetaManagedAgentsAlwaysAskPolicy or BetaManagedAgentsAutoPolicy`

                      Permission policy for tool execution.

                      - `BetaManagedAgentsAlwaysAllowPolicy object`

                        Tool calls are automatically approved without user confirmation.

                        - `type: "always_allow"`

                      - `BetaManagedAgentsAlwaysAskPolicy object`

                        Tool calls require user confirmation before execution.

                        - `type: "always_ask"`

                      - `BetaManagedAgentsAutoPolicy object`

                        The server decides each tool call individually, based on the tool, its input, and the session content so far. A call judged safe evaluates to allow, and a call judged high-risk evaluates to deny. A call the server cannot judge evaluates to ask or, for some causes, to deny (for example, when the organization is out of credits or has reached a spend limit).

                        - `type: "auto"`

                  - `BetaManagedAgentsEditToolConfig object`

                    Configuration for the edit tool.

                    - `type: "edit"`

                    - `enabled: boolean`

                    - `name: "edit"`

                    - `permission_policy: BetaManagedAgentsAlwaysAllowPolicy or BetaManagedAgentsAlwaysAskPolicy or BetaManagedAgentsAutoPolicy`

                      Permission policy for tool execution.

                      - `BetaManagedAgentsAlwaysAllowPolicy object`

                        Tool calls are automatically approved without user confirmation.

                      - `BetaManagedAgentsAlwaysAskPolicy object`

                        Tool calls require user confirmation before execution.

                      - `BetaManagedAgentsAutoPolicy object`

                        The server decides each tool call individually, based on the tool, its input, and the session content so far. A call judged safe evaluates to allow, and a call judged high-risk evaluates to deny. A call the server cannot judge evaluates to ask or, for some causes, to deny (for example, when the organization is out of credits or has reached a spend limit).

                  - `BetaManagedAgentsReadToolConfig object`

                    Configuration for the read tool.

                    - `type: "read"`

                    - `enabled: boolean`

                    - `name: "read"`

                    - `permission_policy: BetaManagedAgentsAlwaysAllowPolicy or BetaManagedAgentsAlwaysAskPolicy or BetaManagedAgentsAutoPolicy`

                      Permission policy for tool execution.

                      - `BetaManagedAgentsAlwaysAllowPolicy object`

                        Tool calls are automatically approved without user confirmation.

                      - `BetaManagedAgentsAlwaysAskPolicy object`

                        Tool calls require user confirmation before execution.

                      - `BetaManagedAgentsAutoPolicy object`

                        The server decides each tool call individually, based on the tool, its input, and the session content so far. A call judged safe evaluates to allow, and a call judged high-risk evaluates to deny. A call the server cannot judge evaluates to ask or, for some causes, to deny (for example, when the organization is out of credits or has reached a spend limit).

                  - `BetaManagedAgentsWriteToolConfig object`

                    Configuration for the write tool.

                    - `type: "write"`

                    - `enabled: boolean`

                    - `name: "write"`

                    - `permission_policy: BetaManagedAgentsAlwaysAllowPolicy or BetaManagedAgentsAlwaysAskPolicy or BetaManagedAgentsAutoPolicy`

                      Permission policy for tool execution.

                      - `BetaManagedAgentsAlwaysAllowPolicy object`

                        Tool calls are automatically approved without user confirmation.

                      - `BetaManagedAgentsAlwaysAskPolicy object`

                        Tool calls require user confirmation before execution.

                      - `BetaManagedAgentsAutoPolicy object`

                        The server decides each tool call individually, based on the tool, its input, and the session content so far. A call judged safe evaluates to allow, and a call judged high-risk evaluates to deny. A call the server cannot judge evaluates to ask or, for some causes, to deny (for example, when the organization is out of credits or has reached a spend limit).

                  - `BetaManagedAgentsGlobToolConfig object`

                    Configuration for the glob tool.

                    - `type: "glob"`

                    - `enabled: boolean`

                    - `name: "glob"`

                    - `permission_policy: BetaManagedAgentsAlwaysAllowPolicy or BetaManagedAgentsAlwaysAskPolicy or BetaManagedAgentsAutoPolicy`

                      Permission policy for tool execution.

                      - `BetaManagedAgentsAlwaysAllowPolicy object`

                        Tool calls are automatically approved without user confirmation.

                      - `BetaManagedAgentsAlwaysAskPolicy object`

                        Tool calls require user confirmation before execution.

                      - `BetaManagedAgentsAutoPolicy object`

                        The server decides each tool call individually, based on the tool, its input, and the session content so far. A call judged safe evaluates to allow, and a call judged high-risk evaluates to deny. A call the server cannot judge evaluates to ask or, for some causes, to deny (for example, when the organization is out of credits or has reached a spend limit).

                  - `BetaManagedAgentsGrepToolConfig object`

                    Configuration for the grep tool.

                    - `type: "grep"`

                    - `enabled: boolean`

                    - `name: "grep"`

                    - `permission_policy: BetaManagedAgentsAlwaysAllowPolicy or BetaManagedAgentsAlwaysAskPolicy or BetaManagedAgentsAutoPolicy`

                      Permission policy for tool execution.

                      - `BetaManagedAgentsAlwaysAllowPolicy object`

                        Tool calls are automatically approved without user confirmation.

                      - `BetaManagedAgentsAlwaysAskPolicy object`

                        Tool calls require user confirmation before execution.

                      - `BetaManagedAgentsAutoPolicy object`

                        The server decides each tool call individually, based on the tool, its input, and the session content so far. A call judged safe evaluates to allow, and a call judged high-risk evaluates to deny. A call the server cannot judge evaluates to ask or, for some causes, to deny (for example, when the organization is out of credits or has reached a spend limit).

                  - `BetaManagedAgentsWebFetchToolConfig object`

                    Configuration for the `web_fetch` tool.

                    - `type: "web_fetch"`

                    - `enabled: boolean`

                    - `name: "web_fetch"`

                    - `permission_policy: BetaManagedAgentsAlwaysAllowPolicy or BetaManagedAgentsAlwaysAskPolicy or BetaManagedAgentsAutoPolicy`

                      Permission policy for tool execution.

                      - `BetaManagedAgentsAlwaysAllowPolicy object`

                        Tool calls are automatically approved without user confirmation.

                      - `BetaManagedAgentsAlwaysAskPolicy object`

                        Tool calls require user confirmation before execution.

                      - `BetaManagedAgentsAutoPolicy object`

                        The server decides each tool call individually, based on the tool, its input, and the session content so far. A call judged safe evaluates to allow, and a call judged high-risk evaluates to deny. A call the server cannot judge evaluates to ask or, for some causes, to deny (for example, when the organization is out of credits or has reached a spend limit).

                    - `url_sources: BetaManagedAgentsWebFetchURLSources or null`

                      Which sources contribute URLs the tool may fetch, always in the object form. Null when not set, which allows every source.

                      - `client_tool_results: BetaManagedAgentsWebFetchURLSourceToolFilter or null`

                        Which custom tools' results contribute URLs that may be fetched. Null when not set, which allows every custom tool's results.

                        - `BetaManagedAgentsWebFetchURLSourceAll object`

                          Every URL from this source may be fetched. This is the default.

                          - `type: "all"`

                        - `BetaManagedAgentsWebFetchURLSourceNone object`

                          This source contributes no URLs that may be fetched.

                          - `type: "none"`

                        - `BetaManagedAgentsWebFetchURLSourceOnly object`

                          Only the named tools' results contribute URLs that may be fetched.

                          - `type: "only"`

                          - `tools: array of BetaManagedAgentsWebFetchURLSourceToolReference`

                            The tools whose results contribute. Between 1 and 128 entries, each with a unique name. An empty list is rejected; use `"none"` to exclude every tool's results.

                            - `type: "tool_reference"`

                              Must be "tool_reference".

                            - `name: string`

                              Name of the tool. Matching is exact and case-sensitive.

                              minLength: 1, maxLength: 128

                        - `BetaManagedAgentsWebFetchURLSourceExcept object`

                          Every tool's results contribute URLs that may be fetched, except the named tools' results.

                          - `type: "except"`

                          - `tools: array of BetaManagedAgentsWebFetchURLSourceToolReference`

                            The tools whose results do not contribute. Between 1 and 128 entries, each with a unique name. An empty list is rejected; use `"all"` to include every tool's results.

                            - `type: "tool_reference"`

                              Must be "tool_reference".

                            - `name: string`

                              Name of the tool. Matching is exact and case-sensitive.

                              minLength: 1, maxLength: 128

                      - `server_tool_results: BetaManagedAgentsWebFetchURLSourceToolFilter or null`

                        Which of the `web_search` and `web_fetch` tools' results contribute URLs that may be fetched. Null when not set, which allows both.

                      - `user_input: BetaManagedAgentsWebFetchURLSourceUserInput or null`

                        Whether URLs in the text of user messages may be fetched. Null when not set, which allows them.

                        - `BetaManagedAgentsWebFetchURLSourceAll object`

                          Every URL from this source may be fetched. This is the default.

                        - `BetaManagedAgentsWebFetchURLSourceNone object`

                          This source contributes no URLs that may be fetched.

                    - `allowed_domains: optional array of string`

                    - `blocked_domains: optional array of string`

                    - `max_content_tokens: optional number or null`

                      format: int32

                  - `BetaManagedAgentsWebSearchToolConfig object`

                    Configuration for the `web_search` tool.

                    - `type: "web_search"`

                    - `enabled: boolean`

                    - `name: "web_search"`

                    - `permission_policy: BetaManagedAgentsAlwaysAllowPolicy or BetaManagedAgentsAlwaysAskPolicy or BetaManagedAgentsAutoPolicy`

                      Permission policy for tool execution.

                      - `BetaManagedAgentsAlwaysAllowPolicy object`

                        Tool calls are automatically approved without user confirmation.

                      - `BetaManagedAgentsAlwaysAskPolicy object`

                        Tool calls require user confirmation before execution.

                      - `BetaManagedAgentsAutoPolicy object`

                        The server evaluates each tool call individually. Based on the tool, its input, and the session content so far, it judges whether the call is safe to execute or high-risk, then allows safe calls and denies high-risk ones. If the server cannot reach a judgment, the call evaluates to ask. For some causes it evaluates to deny instead, for example when the organization is out of credits or has reached a spend limit.

                    - `allowed_domains: optional array of string`

                    - `blocked_domains: optional array of string`

                    - `user_location: optional BetaManagedAgentsUserLocation or null`

                      Approximate user location for search result localization.

                      - `type: "approximate"`

                        Location precision. Only "approximate" is supported.

                      - `city: optional string or null`

                        City name.

                        minLength: 1, maxLength: 255

                      - `country: optional string or null`

                        Two-letter ISO 3166-1 country code, uppercase.

                        pattern: ^[A-Z]{2}$

                      - `region: optional string or null`

                        Region or state name.

                        minLength: 1, maxLength: 255

                      - `timezone: optional string or null`

                        IANA timezone identifier, e.g. "America/Los_Angeles".

                        minLength: 1, maxLength: 255

                - `default_config: BetaManagedAgentsAgentToolsetDefaultConfig`

                  Resolved default configuration for agent tools.

                  - `enabled: boolean`

                  - `permission_policy: BetaManagedAgentsAlwaysAllowPolicy or BetaManagedAgentsAlwaysAskPolicy or BetaManagedAgentsAutoPolicy`

                    Permission policy for tool execution.

                    - `BetaManagedAgentsAlwaysAllowPolicy object`

                      Tool calls are automatically approved without user confirmation.

                    - `BetaManagedAgentsAlwaysAskPolicy object`

                      Tool calls require user confirmation before execution.

                    - `BetaManagedAgentsAutoPolicy object`

                      The server evaluates each tool call individually. Based on the tool, its input, and the session content so far, it judges whether the call is safe to execute or high-risk, then allows safe calls and denies high-risk ones. If the server cannot reach a judgment, the call evaluates to ask. For some causes it evaluates to deny instead, for example when the organization is out of credits or has reached a spend limit.

              - `BetaManagedAgentsMCPToolset object`

                - `type: "mcp_toolset"`

                - `configs: array of BetaManagedAgentsMCPToolConfig`

                  - `enabled: boolean`

                  - `name: string`

                  - `permission_policy: BetaManagedAgentsAlwaysAllowPolicy or BetaManagedAgentsAlwaysAskPolicy or BetaManagedAgentsAutoPolicy`

                    Permission policy for tool execution.

                    - `BetaManagedAgentsAlwaysAllowPolicy object`

                      Tool calls are automatically approved without user confirmation.

                    - `BetaManagedAgentsAlwaysAskPolicy object`

                      Tool calls require user confirmation before execution.

                    - `BetaManagedAgentsAutoPolicy object`

                      The server evaluates each tool call individually. Based on the tool, its input, and the session content so far, it judges whether the call is safe to execute or high-risk, then allows safe calls and denies high-risk ones. If the server cannot reach a judgment, the call evaluates to ask. For some causes it evaluates to deny instead, for example when the organization is out of credits or has reached a spend limit.

                - `default_config: BetaManagedAgentsMCPToolsetDefaultConfig`

                  Resolved default configuration for all tools from an MCP server.

                  - `enabled: boolean`

                  - `permission_policy: BetaManagedAgentsAlwaysAllowPolicy or BetaManagedAgentsAlwaysAskPolicy or BetaManagedAgentsAutoPolicy`

                    Permission policy for tool execution.

                    - `BetaManagedAgentsAlwaysAllowPolicy object`

                      Tool calls are automatically approved without user confirmation.

                    - `BetaManagedAgentsAlwaysAskPolicy object`

                      Tool calls require user confirmation before execution.

                    - `BetaManagedAgentsAutoPolicy object`

                      The server evaluates each tool call individually. Based on the tool, its input, and the session content so far, it judges whether the call is safe to execute or high-risk, then allows safe calls and denies high-risk ones. If the server cannot reach a judgment, the call evaluates to ask. For some causes it evaluates to deny instead, for example when the organization is out of credits or has reached a spend limit.

                - `mcp_server_name: string`

              - `BetaManagedAgentsCustomTool object`

                A custom tool as returned in API responses.

                - `type: "custom"`

                - `description: string`

                - `input_schema: BetaManagedAgentsCustomToolInputSchema`

                  JSON Schema for custom tool input parameters.

                  - `type: "object"`

                  - `properties: optional map[unknown] or null`

                  - `required: optional array of string or null`

                - `name: string`

                - `permission_policy: optional BetaManagedAgentsAlwaysAllowPolicy or BetaManagedAgentsAlwaysAskPolicy or BetaManagedAgentsAutoPolicy`

                  Permission policy for this tool. May be absent when none was set, which is equivalent to `always_allow`.

                  - `BetaManagedAgentsAlwaysAllowPolicy object`

                    Tool calls are automatically approved without user confirmation.

                  - `BetaManagedAgentsAlwaysAskPolicy object`

                    Tool calls require user confirmation before execution.

                  - `BetaManagedAgentsAutoPolicy object`

                    The server evaluates each tool call individually. Based on the tool, its input, and the session content so far, it judges whether the call is safe to execute or high-risk, then allows safe calls and denies high-risk ones. If the server cannot reach a judgment, the call evaluates to ask. For some causes it evaluates to deny instead, for example when the organization is out of credits or has reached a spend limit.

            - `version: number`

              format: int32

          - `BetaManagedAgentsAdvisor object`

            Platform advisor roster entry: a model the session's primary thread may consult mid-turn.

            - `type: "advisor"`

            - `model: string`

              The advisor model ID.

      - `BetaManagedAgentsSessionMultiagent20261001 object`

        Resolved multiagent configuration with three members (`advisor`, `subagents`, and `workflows`), as copied to the `session` at creation.

        - `type: "multiagent_20261001"`

        - `advisor: BetaManagedAgentsMultiagentAdvisor`

          Whether the session's primary thread can consult an advisor model.

          - `BetaManagedAgentsMultiagentAdvisorEnabled object`

            The session's primary thread can consult `model` mid-turn.

            - `type: "enabled"`

            - `model: string`

              The advisor model ID.

          - `BetaManagedAgentsMultiagentAdvisorDisabled object`

            The agent has no advisor.

            - `type: "disabled"`

        - `subagents: BetaManagedAgentsSessionMultiagentSubagents`

          Whether the agent can spawn session threads.

          - `BetaManagedAgentsSessionMultiagentSubagentsEnabled object`

            The agent can spawn session threads.

            - `type: "enabled"`

            - `inline_agents: BetaManagedAgentsMultiagentInlineAgents`

              Whether the agent can define inline agents, which are not saved, when it spawns session threads.

              - `BetaManagedAgentsMultiagentInlineAgentsEnabled object`

                The agent can define inline agents.

                - `type: "enabled"`

              - `BetaManagedAgentsMultiagentInlineAgentsDisabled object`

                The agent cannot define inline agents.

                - `type: "disabled"`

            - `predefined_agents: array of BetaManagedAgentsSessionThreadAgent`

              Full `agent` definitions of the predefined agents, which are saved agents that this agent can spawn as session threads.

              - `type: "agent"`

              - `id: string`

              - `description: string or null`

              - `execution_identity: BetaManagedAgentsExecutionIdentity`

                Execution principal snapshotted from the agent at session creation. Always present; `{"type": "service_account"}` when runs carry no customer-named principal.

              - `mcp_servers: array of BetaManagedAgentsMCPServerURLDefinition`

              - `model: BetaManagedAgentsModelConfig`

                Model identifier and configuration.

              - `name: string`

              - `skills: array of BetaManagedAgentsAnthropicSkill or BetaManagedAgentsCustomSkill`

              - `system: string or null`

              - `tools: array of BetaManagedAgentsAgentToolset20260401 or BetaManagedAgentsMCPToolset or BetaManagedAgentsCustomTool`

              - `version: number`

                format: int32

          - `BetaManagedAgentsMultiagentSubagentsDisabled object`

            The agent cannot spawn session threads.

            - `type: "disabled"`

        - `workflows: BetaManagedAgentsSessionMultiagentWorkflows`

          Whether the agent can start workflow runs.

          - `BetaManagedAgentsSessionMultiagentWorkflowsEnabled object`

            The agent can start workflow runs.

            - `type: "enabled"`

            - `inline_agents: BetaManagedAgentsMultiagentInlineAgents`

              Whether a run's plan can define inline agents, which are not saved.

            - `predefined_agents: array of BetaManagedAgentsSessionThreadAgent`

              Full `agent` definitions of the predefined agents, which are saved agents that a run's plan can use.

              - `type: "agent"`

              - `id: string`

              - `description: string or null`

              - `execution_identity: BetaManagedAgentsExecutionIdentity`

                Execution principal snapshotted from the agent at session creation. Always present; `{"type": "service_account"}` when runs carry no customer-named principal.

              - `mcp_servers: array of BetaManagedAgentsMCPServerURLDefinition`

              - `model: BetaManagedAgentsModelConfig`

                Model identifier and configuration.

              - `name: string`

              - `skills: array of BetaManagedAgentsAnthropicSkill or BetaManagedAgentsCustomSkill`

              - `system: string or null`

              - `tools: array of BetaManagedAgentsAgentToolset20260401 or BetaManagedAgentsMCPToolset or BetaManagedAgentsCustomTool`

              - `version: number`

                format: int32

          - `BetaManagedAgentsMultiagentWorkflowsDisabled object`

            The agent cannot start workflow runs.

            - `type: "disabled"`

    - `name: string`

    - `skills: array of BetaManagedAgentsAnthropicSkill or BetaManagedAgentsCustomSkill`

      - `BetaManagedAgentsAnthropicSkill object`

        A resolved Anthropic-managed skill.

      - `BetaManagedAgentsCustomSkill object`

        A resolved user-created custom skill.

    - `system: string or null`

    - `tools: array of BetaManagedAgentsAgentToolset20260401 or BetaManagedAgentsMCPToolset or BetaManagedAgentsCustomTool`

      - `BetaManagedAgentsAgentToolset20260401 object`

      - `BetaManagedAgentsMCPToolset object`

      - `BetaManagedAgentsCustomTool object`

        A custom tool as returned in API responses.

    - `version: number`

      format: int32

  - `archived_at: string or null`

    When the session was archived. Null if not archived.

    format: date-time

  - `async_tools: BetaManagedAgentsSessionAsyncTools`

    Whether the agent can keep working and respond to messages while its tool calls run.

    - `BetaManagedAgentsSessionAsyncToolsEnabled object`

      The agent can keep working while its tool calls run.

      - `type: "enabled"`

    - `BetaManagedAgentsSessionAsyncToolsDisabled object`

      The agent waits for the results of its tool calls before resuming work.

      - `type: "disabled"`

  - `budget: BetaManagedAgentsBudgetLimit or null`

    The session's enforced spend ceiling, or null when no budget is set.

    - `type: "limit"`

    - `max_list_cost: BetaMonetaryAmount`

      Maximum list cost the session may accrue. List price is used regardless of any negotiated discount, so the cap fires at or before the point where the actual charge reaches this amount.

      - `amount: string`

        Amount in minor units of the currency, as an integer decimal string with no leading zeros: "2500" is $25.00 and "50" is fifty cents. The value is a string rather than a number so that floating-point rounding is never applied.

        maxLength: 19, pattern: ^(0|[1-9]\d*)$

      - `currency: BetaCurrency`

        Uppercase ISO-4217 currency code. `USD` is the only currency currently supported; the accepted set is closed and grows only when a new currency is priced.

  - `created_at: string`

    When the session was created, as an RFC 3339 timestamp.

    format: date-time

  - `environment_id: string`

  - `metadata: map[string]`

  - `outcome_evaluations: array of BetaManagedAgentsOutcomeEvaluationResource`

    Per-outcome evaluation state. One entry per `define_outcome` event sent to the session.

    - `type: "outcome_evaluation"`

    - `completed_at: string or null`

      When the outcome reached a terminal result. Null while `pending`/`running`/`evaluating`.

      format: date-time

    - `description: string`

      What the agent should produce.

    - `explanation: string or null`

      Grader's verdict text from the most recent evaluation. For `satisfied`, it explains why the criteria are met; for `needs_revision` (intermediate), what is missing; for `failed`, why the outcome is unrecoverable.

    - `iteration: number`

      0-indexed revision cycle the outcome is currently on.

      format: int32

    - `outcome_id: string`

      Server-generated ID for this outcome, prefixed with `outc_`.

    - `result: string`

      Current evaluation state. `pending` before the agent begins work; `running` while producing or revising; `evaluating` while the grader scores; `satisfied`/`max_iterations_reached`/`failed`/`interrupted` are terminal.

  - `resources: array of BetaManagedAgentsSessionResource`

    - `BetaManagedAgentsGitHubRepositoryResource object`

      - `type: "github_repository"`

      - `id: string`

      - `created_at: string`

        When the resource was created, as an RFC 3339 timestamp.

        format: date-time

      - `mount_path: string`

      - `updated_at: string`

        When the resource was last updated, as an RFC 3339 timestamp.

        format: date-time

      - `url: string`

      - `checkout: optional BetaManagedAgentsBranchCheckout or BetaManagedAgentsCommitCheckout or null`

        - `BetaManagedAgentsBranchCheckout object`

          - `type: "branch"`

          - `name: string`

            Branch name to check out.

            minLength: 1, maxLength: 255

        - `BetaManagedAgentsCommitCheckout object`

          - `type: "commit"`

          - `sha: string`

            Full commit SHA to check out.

            minLength: 7, maxLength: 64, pattern: ^[0-9a-fA-F]+$

    - `BetaManagedAgentsFileResource object`

      - `type: "file"`

      - `id: string`

      - `created_at: string`

        When the resource was created, as an RFC 3339 timestamp.

        format: date-time

      - `file_id: string`

      - `mount_path: string`

      - `updated_at: string`

        When the resource was last updated, as an RFC 3339 timestamp.

        format: date-time

    - `BetaManagedAgentsMemoryStoreResource object`

      A memory store attached to an agent session.

      - `type: "memory_store"`

      - `memory_store_id: string`

        The memory store ID (`memstore_...`). Must belong to the caller's organization and workspace.

        pattern: ^memstore_[a-zA-Z0-9_]+$

      - `access: optional "read_write" or "read_only" or null`

        Access mode for the mounted store. Defaults to `read_write`. `read_only` mounts the store as a read-only filesystem.

        - `"read_write"`

        - `"read_only"`

      - `description: optional string`

        Description of the memory store, snapshotted at attach time. Rendered into the agent's system prompt. Empty string when the store has no description.

      - `instructions: optional string or null`

        Per-attachment guidance for the agent on how to use this store. Rendered into the memory section of the system prompt. Maximum 4096 characters.

        maxLength: 4096

      - `mount_path: optional string or null`

        Filesystem path where the store is mounted in the session container, e.g. `/mnt/memory/user-preferences`. Derived from the store's name. Output-only.

      - `name: optional string or null`

        Display name of the memory store, snapshotted at attach time. Later edits to the store's name do not propagate to this resource.

  - `stats: BetaManagedAgentsSessionStats`

    Timing statistics for the session.

    - `active_seconds: optional number`

      Cumulative time in seconds spent in `running` status, summed over each thread's own active time. Excludes idle time.

      format: double

    - `duration_seconds: optional number`

      Elapsed time in seconds since session creation. For terminated sessions, the value is frozen at the final update.

      format: double

  - `status: "rescheduling" or "running" or "idle" or "terminated"`

    - `"rescheduling"`

      A transient error occurred; the session is retrying automatically.

    - `"running"`

      Agent is actively executing.

    - `"idle"`

      Agent is waiting for input, including user messages or tool confirmations. Sessions start in idle.

    - `"terminated"`

      Session has ended, due to either an error or completion.

  - `title: string or null`

  - `updated_at: string`

    When the session was last updated, as an RFC 3339 timestamp.

    format: date-time

  - `usage: BetaManagedAgentsSessionUsage`

    Cumulative usage for the session: tokens, active time, list cost, and server tool requests.

    - `active_seconds: optional number`

      Cumulative time in seconds during which the session had at least one thread in `running` status. Overlapping activity from concurrent threads is counted once, unlike `stats.active_seconds`, which sums each thread's own active time. This is the duration the session's runtime cost is priced on.

      format: double

    - `cache_creation: optional BetaManagedAgentsCacheCreationUsage`

      Tokens used to create prompt cache entries, broken down by cache TTL.

      - `ephemeral_1h_input_tokens: optional number`

        Tokens used to create 1-hour ephemeral cache entries.

        format: int64

      - `ephemeral_5m_input_tokens: optional number`

        Tokens used to create 5-minute ephemeral cache entries.

        format: int64

    - `cache_read_input_tokens: optional number`

      Total tokens read from prompt cache.

      format: int64

    - `input_tokens: optional number`

      Total input tokens consumed across all turns.

      format: int64

    - `list_cost: optional BetaMonetaryAmount or null`

      Cumulative list cost of the session across all turns, priced at public list rates. Absent until cost tracking is available for the session.

    - `output_tokens: optional number`

      Total output tokens generated across all turns.

      format: int64

    - `server_tool_use: optional BetaManagedAgentsServerToolUsage or null`

      Cumulative server-executed tool usage across all turns. Absent until server-tool tracking is available for the session.

      - `web_fetch_requests: optional number`

        Number of server-executed web fetch requests.

        format: int32

      - `web_search_requests: optional number`

        Number of server-executed web search requests.

        format: int32

  - `vault_ids: array of string`

    Vault IDs attached to the session at creation. Empty when no vaults were supplied.

  - `deployment_id: optional string or null`

    Deployment ID when the session was created from a deployment reference. Null otherwise.
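
The `url_sources` tool filters in the schema above (`all`, `none`, `only`, `except`) can be sketched as a small client-side check. This is a minimal illustration of the documented rules, not the server's implementation. The function name `tool_contributes`, its return codes, the literal `null` for an unset filter, and the tool name `lookup_order` are hypothetical.

```bash
# Hypothetical helper: does a tool's result contribute fetchable URLs?
# Usage: tool_contributes FILTER_TYPE TOOL_NAME [LISTED_TOOL...]
# Returns 0 (contributes), 1 (does not contribute), or 2 (invalid filter).
tool_contributes() {
  filter_type=$1
  tool=$2
  shift 2

  case $filter_type in
    all | null) return 0 ;; # assumption: "null" stands in for an unset filter
    none) return 1 ;;
    only | except) ;;
    *) return 2 ;;
  esac

  # "only" and "except" require between 1 and 128 entries.
  if [ "$#" -lt 1 ] || [ "$#" -gt 128 ]; then
    return 2
  fi

  # Names are matched exactly, including case.
  listed=false
  for name in "$@"; do
    if [ "$name" = "$tool" ]; then
      listed=true
    fi
  done

  if [ "$filter_type" = only ]; then
    [ "$listed" = true ]
  else
    [ "$listed" = false ]
  fi
}

# "lookup_order" is a hypothetical custom tool name.
tool_contributes only lookup_order lookup_order && echo "allowed" # prints "allowed"
tool_contributes only Lookup_Order lookup_order || echo "blocked" # prints "blocked"
```

The sketch does not check that the listed names are unique, which the schema also requires.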

## Example

```bash
curl https://api.anthropic.com/v1/sessions \
    -H 'Content-Type: application/json' \
    -H 'anthropic-version: 2026-10-21' \
    -H 'anthropic-beta: managed-agents-2026-04-01' \
    -H "Authorization: Bearer $ANTHROPIC_API_KEY" \
    -d '{
          "agent": "agent_011CZkYpogX7uDKUyvBTophP",
          "environment_id": "env_011CZkZ9X2dpNyB7HsEFoRfW",
          "initial_events": [
            {
              "content": [
                {
                  "text": "Where is my order #1234?",
                  "type": "text"
                }
              ],
              "type": "user.message"
            }
          ],
          "title": "Order #1234 inquiry"
        }'
```
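
In a script you usually need the new session's `id`. The following is a minimal sketch that wraps the request above and prints that ID. It assumes `initial_events` and `title` can be omitted, that session IDs start with `sesn_` as in the sample response, and that curl is 7.76.0 or later (for `--fail-with-body`). The function name `create_session` is hypothetical.

```bash
# Hypothetical helper. Usage: create_session AGENT_ID ENVIRONMENT_ID
# Prints the session ID on success; prints the response to stderr on failure.
create_session() {
  # Assumption: only "agent" and "environment_id" are required in the body.
  response=$(curl --silent --show-error --fail-with-body \
    https://api.anthropic.com/v1/sessions \
    -H 'Content-Type: application/json' \
    -H 'anthropic-version: 2026-10-21' \
    -H 'anthropic-beta: managed-agents-2026-04-01' \
    -H "Authorization: Bearer $ANTHROPIC_API_KEY" \
    -d "{\"agent\": \"$1\", \"environment_id\": \"$2\"}") || {
    printf '%s\n' "$response" >&2
    return 1
  }

  # Assumption: the session ID is the "id" value that starts with "sesn_".
  session_id=$(printf '%s\n' "$response" |
    sed -n 's/.*"id": *"\(sesn_[A-Za-z0-9]*\)".*/\1/p' | head -n 1)

  if [ -z "$session_id" ]; then
    printf '%s\n' "$response" >&2
    return 1
  fi
  printf '%s\n' "$session_id"
}
```

Call it as `id=$(create_session agent_011CZkYpogX7uDKUyvBTophP env_011CZkZ9X2dpNyB7HsEFoRfW)`. The `sed` match avoids extra dependencies; where a JSON parser is available, `jq -r .id` is more robust.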

### Response (200)

```json
{
  "id": "sesn_011CZkZAtmR3yMPDzynEDxu7",
  "agent": {
    "id": "agent_011CZkYpogX7uDKUyvBTophP",
    "description": "A general-purpose starter agent.",
    "execution_identity": {
      "type": "service_account"
    },
    "mcp_servers": [
      {
        "name": "example-mcp",
        "type": "url",
        "url": "https://example-server.modelcontextprotocol.io/sse"
      }
    ],
    "model": {
      "id": "claude-opus-5-5",
      "effort": {
        "type": "low"
      },
      "inference_geo": "inference_geo",
      "speed": "standard"
    },
    "multiagent": null,
    "name": "My First Agent",
    "skills": [
      {
        "skill_id": "xlsx",
        "type": "anthropic",
        "version": "1"
      },
      {
        "skill_id": "skill_011CZkZFNu9hAbo3jZPRgTmx",
        "type": "custom",
        "version": "2"
      }
    ],
    "system": "You are a general-purpose agent that can research, write code, run commands, and use connected tools to complete the user's task end to end.",
    "tools": [
      {
        "configs": [],
        "default_config": {
          "enabled": true,
          "permission_policy": {
            "type": "always_ask"
          }
        },
        "type": "agent_toolset_20260401"
      }
    ],
    "type": "agent",
    "version": 1
  },
  "archived_at": null,
  "async_tools": {
    "type": "disabled"
  },
  "budget": null,
  "created_at": "2026-03-15T10:00:00Z",
  "environment_id": "env_011CZkZ9X2dpNyB7HsEFoRfW",
  "metadata": {},
  "outcome_evaluations": [
    {
      "completed_at": "2026-03-15T10:02:31Z",
      "description": "Produce a 2-page summary as summary.md",
      "explanation": "All five sections present with inline citations.",
      "iteration": 0,
      "outcome_id": "outc_011CZkZRSw2kEfs6ncTVmjxP",
      "result": "satisfied",
      "type": "outcome_evaluation"
    }
  ],
  "resources": [
    {
      "id": "sesrsc_011CZkZBJq5dWxk9fVLNcPht",
      "created_at": "2026-03-15T10:00:00Z",
      "file_id": "file_011CNha8iCJcU1wXNR6q4V8w",
      "mount_path": "/uploads/receipt.pdf",
      "type": "file",
      "updated_at": "2026-03-15T10:00:00Z"
    },
    {
      "id": "sesrsc_011CZkZCKr6eXym1gWMPdQiu",
      "created_at": "2026-03-15T10:00:00Z",
      "mount_path": "/workspace/example-repo",
      "type": "github_repository",
      "updated_at": "2026-03-15T10:00:00Z",
      "url": "https://github.com/example-org/example-repo",
      "checkout": {
        "name": "main",
        "type": "branch"
      }
    }
  ],
  "stats": {
    "active_seconds": 0,
    "duration_seconds": 0
  },
  "status": "idle",
  "title": "Order #1234 inquiry",
  "type": "session",
  "updated_at": "2026-03-15T10:00:00Z",
  "usage": {
    "active_seconds": 0,
    "cache_creation": {
      "ephemeral_1h_input_tokens": 0,
      "ephemeral_5m_input_tokens": 0
    },
    "cache_read_input_tokens": 0,
    "input_tokens": 0,
    "list_cost": {
      "amount": "2500",
      "currency": "USD"
    },
    "output_tokens": 0,
    "server_tool_use": {
      "web_fetch_requests": 0,
      "web_search_requests": 3
    }
  },
  "vault_ids": [
    "vlt_011CZkZDLs7fYzm1hXNPeRjv"
  ],
  "deployment_id": "deployment_id"
}
```
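
Two values in this response need some interpretation: `usage.list_cost.amount` is a string in minor units, and `outcome_evaluations[].result` may or may not be terminal. A minimal sketch of both checks follows, assuming `USD` (two minor-unit digits). The function names `format_usd` and `outcome_is_terminal` are hypothetical.

```bash
# Hypothetical helper: format a minor-unit amount string as dollars.
# Assumption: the currency is USD, so the last two digits are cents.
format_usd() {
  amount=$1

  # Mirror the schema: digits only, no leading zeros, at most 19 characters.
  case $amount in
    '' | *[!0-9]* | 0?*) return 1 ;;
  esac
  [ "${#amount}" -le 19 ] || return 1

  # Pad to three digits so there is always a dollar part.
  while [ "${#amount}" -lt 3 ]; do
    amount="0$amount"
  done

  dollars=${amount%??}
  cents=${amount#"$dollars"}
  printf '$%s.%s\n' "$dollars" "$cents"
}

# Hypothetical helper: succeed only for the documented terminal results.
outcome_is_terminal() {
  case $1 in
    satisfied | max_iterations_reached | failed | interrupted) return 0 ;;
    *) return 1 ;;
  esac
}

format_usd 2500 # prints $25.00
format_usd 50   # prints $0.50
outcome_is_terminal satisfied && echo "done" # prints "done"
```

`format_usd` slices the string instead of dividing, because a 19-digit amount can exceed the signed 64-bit range of shell arithmetic.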

## Example (Claude Platform on AWS)

```bash
curl "https://aws-external-anthropic.$AWS_REGION.api.aws/v1/sessions" \
    -H 'Content-Type: application/json' \
    -H 'anthropic-version: 2026-10-21' \
    -H 'anthropic-beta: managed-agents-2026-04-01' \
    --aws-sigv4 "aws:amz:$AWS_REGION:aws-external-anthropic" \
    --user "$AWS_ACCESS_KEY_ID:$AWS_SECRET_ACCESS_KEY" \
    -H "x-amz-security-token: $AWS_SESSION_TOKEN" \
    -H "anthropic-workspace-id: $ANTHROPIC_AWS_WORKSPACE_ID" \
    -d '{
          "agent": "agent_011CZkYpogX7uDKUyvBTophP",
          "environment_id": "env_011CZkZ9X2dpNyB7HsEFoRfW",
          "initial_events": [
            {
              "content": [
                {
                  "text": "Where is my order #1234?",
                  "type": "text"
                }
              ],
              "type": "user.message"
            }
          ],
          "title": "Order #1234 inquiry"
        }'
```
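
AWS issues a session token only with temporary credentials. The following is a minimal sketch that reuses the options above and sends `x-amz-security-token` only when `AWS_SESSION_TOKEN` is set. It assumes the endpoint also accepts long-lived access keys without a token and that curl is 7.75.0 or later (for `--aws-sigv4`). The function name `aws_post` is hypothetical.

```bash
# Hypothetical helper. Usage: aws_post API_PATH JSON_BODY
aws_post() {
  api_path=$1
  body=$2

  # Collect the signing options in the positional parameters.
  set -- \
    --aws-sigv4 "aws:amz:$AWS_REGION:aws-external-anthropic" \
    --user "$AWS_ACCESS_KEY_ID:$AWS_SECRET_ACCESS_KEY"

  # Assumption: the token header is needed only for temporary credentials.
  if [ -n "${AWS_SESSION_TOKEN:-}" ]; then
    set -- "$@" -H "x-amz-security-token: $AWS_SESSION_TOKEN"
  fi

  curl "https://aws-external-anthropic.$AWS_REGION.api.aws$api_path" "$@" \
    -H 'Content-Type: application/json' \
    -H 'anthropic-version: 2026-10-21' \
    -H 'anthropic-beta: managed-agents-2026-04-01' \
    -H "anthropic-workspace-id: $ANTHROPIC_AWS_WORKSPACE_ID" \
    -d "$body"
}
```

For example, `aws_post /v1/sessions "$(cat session.json)"` sends a body stored in a hypothetical `session.json` file.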

## Example (Google Cloud, Anthropic managed)

```bash
curl "https://claude.googleapis.com/v1/projects/$ANTHROPIC_GOOGLE_CLOUD_PROJECT/locations/global/workspaces/$ANTHROPIC_GOOGLE_CLOUD_WORKSPACE_ID/invoke/v1/sessions" \
    -H 'Content-Type: application/json' \
    -H 'anthropic-version: 2026-10-21' \
    -H 'anthropic-beta: managed-agents-2026-04-01' \
    -H "Authorization: Bearer $(gcloud auth application-default print-access-token)" \
    -d '{
          "agent": "agent_011CZkYpogX7uDKUyvBTophP",
          "environment_id": "env_011CZkZ9X2dpNyB7HsEFoRfW",
          "initial_events": [
            {
              "content": [
                {
                  "text": "Where is my order #1234?",
                  "type": "text"
                }
              ],
              "type": "user.message"
            }
          ],
          "title": "Order #1234 inquiry"
        }'
```
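
The Google Cloud URL above is a project and workspace prefix followed by the API path. If either variable is unset, the shell expands it to an empty path segment. A minimal sketch that builds the URL and fails early instead is shown here; it uses the `global` location from the example, and the function name `gcp_invoke_url` is hypothetical.

```bash
# Hypothetical helper. Usage: gcp_invoke_url API_PATH
gcp_invoke_url() {
  project=${ANTHROPIC_GOOGLE_CLOUD_PROJECT:-}
  workspace=${ANTHROPIC_GOOGLE_CLOUD_WORKSPACE_ID:-}

  # Refuse to build a URL with empty path segments.
  if [ -z "$project" ] || [ -z "$workspace" ]; then
    echo "set ANTHROPIC_GOOGLE_CLOUD_PROJECT and ANTHROPIC_GOOGLE_CLOUD_WORKSPACE_ID" >&2
    return 1
  fi

  # Uses the "global" location, as in the example request.
  printf 'https://claude.googleapis.com/v1/projects/%s/locations/global/workspaces/%s/invoke%s\n' \
    "$project" "$workspace" "$1"
}
```

Use it as `url=$(gcp_invoke_url /v1/sessions) && curl "$url"`, followed by the same headers and body as the request above.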