---
title: Create Skill
url: https://platform.claude.com/docs/en/api/beta/skills/create
---

# Create Skill

**POST** `/v1/skills`

Creates a new Skill from a set of uploaded files.

## Headers

- `"anthropic-version": optional string`

  The version of the Claude API you want to use.

  Read more about [versioning and our version history](https://platform.claude.com/docs/en/api/versioning?sdk=http).

- `"anthropic-beta": optional array of AnthropicBeta`

  Optional header to specify the beta version(s) you want to use.

  - `string`

  - `"computer-use-2024-10-22"`

  - `"computer-use-2025-01-24"`

  - `"output-128k-2025-02-19"`

  - `"mcp-client-2025-04-04"`

  - `"mcp-client-2025-11-20"`

  - `"dev-full-thinking-2025-05-14"`

  - `"interleaved-thinking-2025-05-14"`

  - `"code-execution-2025-05-22"`

  - `"context-1m-2025-08-07"`

  - `"context-management-2025-06-27"`

  - `"model-context-window-exceeded-2025-08-26"`

  - `"fast-mode-2026-02-01"`

  - `"output-300k-2026-03-24"`

  - `"user-profiles-2026-03-24"`

  - `"user-profiles-2026-08-18"`

  - `"user-profiles-2026-09-04"`

  - `"advisor-tool-2026-03-01"`

  - `"managed-agents-2026-04-01"`

  - `"dreaming-2026-04-21"`

  - `"thinking-token-count-2026-05-13"`

  - `"server-side-fallback-2026-06-01"`

  - `"server-side-fallback-2026-07-01"`

  - `"fallback-credit-2026-06-01"`

  - `"fallback-credit-2026-07-01"`

  - `"agent-memory-2026-07-22"`

  - `"mid-conversation-tool-changes-2026-07-01"`

  - `"compact-2026-01-12"`

  - `"computer-use-2025-11-24"`

  - `"mcp-tunnels-2026-06-22"`

  - `"structured-outputs-2025-11-13"`

  - `"task-budgets-2026-03-13"`

  - `"thinking-display-updates-2026-08-18"`

  - `"mid-conversation-output-config-2026-07-01"`

  - `"thinking-binding-controls-2026-08-01"`

  - `"mid-conversation-system-clear-at-2026-08-21"`

  - `"compact-2026-09-04"`

  - `"inline-tools-2026-09-15"`

  - `"mcp-client-2026-09-15"`

  - `"ce-plugins-2026-09-01"`

  - `"spend-limit-reads-2026-09-26"`

  - `"telemetry-destinations-2026-08-11"`

  - `"webhooks-2026-10-07"`

  - `"admin-user-sign-out-2026-10-08"`

  - `"message-threads-2026-08-12"`

  - `"analytics-usage-cost-2026-08-24"`

  - `"experimental-claude-tag-2026-10-21"`

  - `"admin-ip-allowlist-2026-10-22"`

  - `"ce-claude-code-managed-settings-2026-10-06"`

  - `"ce-connectors-2026-09-16"`

  - `"ce-project-tags-2026-10-09"`

  - `"efs-2026-10-01"`

  - `"google-managed-data-controls-2026-09-01"`

  - `"mcp-client-2026-11-21"`

  - `"platform-efs-attestation-2026-11-05"`

  - `"resumption-2026-10-08"`

  - `"thinking-display-titles-2026-12-01"`

  - `"user-profiles-billing-2026-10-01"`

- `"anthropic-workspace-id": optional string`

  Optional header to select the Workspace for this request. The value is a Workspace ID (for example, `wrkspc_011CZkZaBF1tNoB5wlCeusgy`).

  Only needed for credentials that can act on more than one Workspace. A credential that belongs to a specific Workspace may omit it; if sent, it must match that Workspace.
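
Because `anthropic-beta` and `anthropic-workspace-id` are only needed in some cases, a script may want to attach them conditionally. The following is a minimal sketch of one way to do that. The `anthropic_curl` wrapper and the `ANTHROPIC_WORKSPACE_ID` and `ANTHROPIC_BETAS` variables are hypothetical names. Several beta names are sent as one comma-separated value.

```bash
# anthropic_curl: hypothetical wrapper that adds request headers to a curl call.
# Usage: anthropic_curl URL [extra curl arguments...]
anthropic_curl() {
  # Send the Workspace header only when a Workspace ID is set (hypothetical variable).
  if [ -n "${ANTHROPIC_WORKSPACE_ID:-}" ]; then
    set -- "$@" -H "anthropic-workspace-id: $ANTHROPIC_WORKSPACE_ID"
  fi

  # Multiple beta names go in one header, separated by commas.
  if [ -n "${ANTHROPIC_BETAS:-}" ]; then
    set -- "$@" -H "anthropic-beta: $ANTHROPIC_BETAS"
  fi

  # The version and authorization headers are sent on every call.
  curl "$@" \
      -H 'anthropic-version: 2026-10-21' \
      -H "Authorization: Bearer $ANTHROPIC_API_KEY"
}
```

Leaving `ANTHROPIC_WORKSPACE_ID` unset suits a credential that belongs to a single Workspace, since it avoids sending a value that might not match.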

## Body parameters (form-data)

- `"files[]": array of file`

  Files to upload for the Skill.

  All files must be in the same top-level directory, and that directory must contain a `SKILL.md` file at its root.

- `display_name: optional string or null`

  Human-readable, single-line label for the Skill. Maximum 255 characters.
  If omitted, it is derived from the `name` field in the `SKILL.md`
  frontmatter. It does not need to be unique.
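
By default, curl sends only a file's base name in a multipart upload, so the directory layout is lost unless each part sets `filename` explicitly. The sketch below uploads a whole directory while keeping relative paths. The `create_skill` helper is hypothetical. It assumes the API reads the top-level directory from each part's `filename`, and that file paths contain no newlines, commas, semicolons, or quotes.

```bash
# create_skill: hypothetical helper that uploads a directory as a Skill.
# Usage: create_skill DIR [DISPLAY_NAME]
# The body runs in a subshell so cd and variables do not leak to the caller.
create_skill() (
  dir=${1%/}
  label=${2:-}

  # SKILL.md must sit at the root of the top-level directory.
  if [ ! -f "$dir/SKILL.md" ]; then
    echo "error: $dir/SKILL.md not found" >&2
    return 1
  fi

  # Work from the parent so every path starts with the directory name.
  top=$(basename "$dir")
  cd "$(dirname "$dir")" || return 1

  # Build one files[] part per file.
  # Assumption: the API derives the directory layout from filename.
  set --
  while IFS= read -r path; do
    set -- "$@" -F "files[]=@$path;filename=$path"
  done <<EOF
$(find "$top" -type f | sort)
EOF

  # --form-string sends the value literally, even if it starts with @ or <.
  if [ -n "$label" ]; then
    set -- "$@" --form-string "display_name=$label"
  fi

  curl https://api.anthropic.com/v1/skills \
      -H 'anthropic-version: 2026-10-21' \
      -H "Authorization: Bearer $ANTHROPIC_API_KEY" \
      "$@"
)
```

For a hypothetical directory named `my-skill`, `create_skill my-skill 'My Skill'` sets the label explicitly, while `create_skill my-skill` leaves it to be derived from the frontmatter `name`.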

## Returns

- `BetaSkill object`

  - `type: "skill"`

    Object type.

    For Skills, this is always `"skill"`.

    default: skill

  - `id: string`

    Unique identifier for the Skill.

    The format and length of IDs may change over time.

  - `created_at: string`

    ISO 8601 timestamp of when the Skill was created.

    format: date-time

  - `display_name: string`

    Human-readable, single-line label for the Skill. Maximum 255 characters.
    Always set: if omitted at creation, it is derived from the `name` field in
    the `SKILL.md` frontmatter. Not unique.

  - `latest_version_id: string`

    ID of the newest Skill Version, which is the version that `latest` references resolve to. Always set, because a Skill holds at least one version.

  - `source: BetaSkillSource`

    Where the Skill comes from.

    - `type: "custom" or "anthropic" or "anthropic_example" or "plugin"`

      Where the Skill comes from.

      Possible values:

      * `"custom"`: authored by the platform user; private to their workspace
      * `"anthropic"`: published by Anthropic; shared and read-only
      * `"anthropic_example"`: Anthropic-published sample Skill
      * `"plugin"`: resolved from an installed plugin

      - `"custom"`

      - `"anthropic"`

      - `"anthropic_example"`

      - `"plugin"`

  - `updated_at: string`

    ISO 8601 timestamp of when the Skill was last updated.

    format: date-time
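
A minimal sketch of reading these fields from a response follows. It assumes `jq` is installed; the `summarize_skill` helper and its output format are hypothetical.

```bash
# summarize_skill: hypothetical helper that reads a BetaSkill object on stdin
# and prints a one-line summary. Assumes jq is installed.
summarize_skill() {
  # source is an object, so its value is read from .source.type.
  jq -r '"\(.display_name): id=\(.id) latest=\(.latest_version_id) source=\(.source.type)"'
}
```

Since `display_name` is not unique, `id` is the safer value to store. Treating it as an opaque string avoids breakage if the ID format or length changes.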

## Errors

In addition to the general [HTTP errors](https://platform.claude.com/docs/en/api/errors?sdk=http) that any method can return, this method can return the codes below.

Each code is the value of `error.details.error_code` in the response body.

- `claude_code_key_creator_not_member` (HTTP status 400)

  The API key belongs to the Claude Code workspace, and the user who created it is no longer a member of the organization or of that workspace.

- `cmek_key_disabled` (HTTP status 400)

  The workspace's customer-managed encryption key is disabled or revoked. Re-enable the key, then retry.

- `cmek_key_network_blocked` (HTTP status 400)

  The key management service's network access controls blocked the request to the workspace's customer-managed encryption key. The key itself may be healthy.

- `organization_on_hold` (HTTP status 400)

  Anthropic has disabled the organization for trust and safety reasons. An organization disabled for any other reason, such as billing, does not get this code. `appeal_url`, when present, is where the organization can appeal.

- `storage_quota_exceeded` (HTTP status 400)

  The organization's file storage quota is exhausted. Delete files to free up space, then retry the upload.

- `cmek_context_unavailable` (HTTP status 503)

  The workspace's encryption settings could not be read, so the request was refused. Retry in a few minutes.
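
These codes call for different responses: one clears by waiting, two call for a fix followed by a retry, and the rest point to an account or configuration problem. One possible way to branch on them is sketched here. The helper names and action labels are hypothetical, the grouping is an interpretation of the descriptions above, and `jq` is assumed to be installed.

```bash
# next_step: hypothetical helper that maps an error code to an action label.
next_step() {
  case "$1" in
    # Transient: the same request may succeed in a few minutes.
    cmek_context_unavailable)
      echo retry-later ;;
    # Re-enable the key or delete files, then retry.
    cmek_key_disabled | storage_quota_exceeded)
      echo fix-then-retry ;;
    # Assumption: these need someone to review the account or configuration.
    claude_code_key_creator_not_member | cmek_key_network_blocked | organization_on_hold)
      echo needs-review ;;
    # No code or an unlisted code: fall back to general HTTP error handling.
    *)
      echo general-error ;;
  esac
}

# classify_error: hypothetical helper that reads an error body on stdin.
# "// empty" makes jq print nothing when error_code is absent.
classify_error() {
  next_step "$(jq -r '.error.details.error_code // empty')"
}
```

Branching on `error_code` rather than the HTTP status matters here because five of the six codes share status 400.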

## Example

```bash
# Upload the Skill's files as multipart form data; repeat -F once per file.
curl https://api.anthropic.com/v1/skills \
    -H 'Content-Type: multipart/form-data' \
    -H 'anthropic-version: 2026-10-21' \
    -H "Authorization: Bearer $ANTHROPIC_API_KEY" \
    -F 'files[]=@/path/to/file'
```

### Response (200)

```json
{
  "id": "skill_01JAbcdefghijklmnopqrstuvw",
  "created_at": "2024-10-30T23:58:27.427722Z",
  "display_name": "display_name",
  "latest_version_id": "latest_version_id",
  "source": {
    "type": "custom"
  },
  "type": "skill",
  "updated_at": "2024-10-30T23:58:27.427722Z"
}
```

## Example (Claude Platform on AWS)

```bash
# Use the regional endpoint and select the Workspace with a header.
curl "https://aws-external-anthropic.${AWS_REGION}.api.aws/v1/skills" \
    -H 'Content-Type: multipart/form-data' \
    -H 'anthropic-version: 2026-10-21' \
    -H "Authorization: Bearer $ANTHROPIC_AWS_API_KEY" \
    -H "anthropic-workspace-id: $ANTHROPIC_AWS_WORKSPACE_ID" \
    -F 'files[]=@/path/to/file'
```

## Example (Google Cloud, Anthropic managed)

```bash
# The project and Workspace are part of the URL; gcloud supplies the access token.
curl "https://claude.googleapis.com/v1/projects/${ANTHROPIC_GOOGLE_CLOUD_PROJECT}/locations/global/workspaces/${ANTHROPIC_GOOGLE_CLOUD_WORKSPACE_ID}/invoke/v1/skills" \
    -H 'Content-Type: multipart/form-data' \
    -H 'anthropic-version: 2026-10-21' \
    -H "Authorization: Bearer $(gcloud auth application-default print-access-token)" \
    -F 'files[]=@/path/to/file'
```

## Example (Microsoft Foundry)

```bash
# Authenticate with the api-key header instead of Authorization.
curl "https://${ANTHROPIC_FOUNDRY_RESOURCE}.services.ai.azure.com/anthropic/v1/skills" \
    -H 'Content-Type: multipart/form-data' \
    -H 'anthropic-version: 2026-10-21' \
    -H "api-key: $ANTHROPIC_FOUNDRY_API_KEY" \
    -F 'files[]=@/path/to/file'
```