---
title: Create Skill Version
url: https://platform.claude.com/docs/en/api/beta/skills/versions/create
---

# Create Skill Version

**POST** `/v1/skills/{skill_id}/versions`

Create a new version of an existing skill by uploading its files.

## Path parameters

- `skill_id: string`

  Unique identifier for the skill.

  The format and length of IDs may change over time.
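
Because the ID format may change, it is safer to treat `skill_id` as an opaque string. A minimal sketch of that approach follows; the `versions_url` helper is hypothetical, and it assumes the ID needs no percent-encoding in a URL path.

```bash
# Hypothetical helper: prints the endpoint URL for a given skill ID.
versions_url() {
  local skill_id="$1"
  # Reject only the empty string; do not check the prefix or length.
  if [ -z "$skill_id" ]; then
    echo "skill_id is required" >&2
    return 1
  fi
  # Assumption: the ID can be placed in the path without percent-encoding.
  printf 'https://api.anthropic.com/v1/skills/%s/versions\n' "$skill_id"
}

versions_url "skill_01JAbcdefghijklmnopqrstuvw"
# prints https://api.anthropic.com/v1/skills/skill_01JAbcdefghijklmnopqrstuvw/versions
```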

## Headers

- `"anthropic-version": optional string`

  The version of the Claude API you want to use.

  For details and the version history, see the [versioning documentation](https://platform.claude.com/docs/en/api/versioning?sdk=http).

- `"anthropic-beta": optional array of AnthropicBeta`

  Optional header that specifies the beta version(s) you want to use.

  - `string`

  - `"computer-use-2024-10-22"`

  - `"computer-use-2025-01-24"`

  - `"output-128k-2025-02-19"`

  - `"mcp-client-2025-04-04"`

  - `"mcp-client-2025-11-20"`

  - `"dev-full-thinking-2025-05-14"`

  - `"interleaved-thinking-2025-05-14"`

  - `"code-execution-2025-05-22"`

  - `"context-1m-2025-08-07"`

  - `"context-management-2025-06-27"`

  - `"model-context-window-exceeded-2025-08-26"`

  - `"fast-mode-2026-02-01"`

  - `"output-300k-2026-03-24"`

  - `"user-profiles-2026-03-24"`

  - `"user-profiles-2026-08-18"`

  - `"user-profiles-2026-09-04"`

  - `"advisor-tool-2026-03-01"`

  - `"managed-agents-2026-04-01"`

  - `"dreaming-2026-04-21"`

  - `"thinking-token-count-2026-05-13"`

  - `"server-side-fallback-2026-06-01"`

  - `"server-side-fallback-2026-07-01"`

  - `"fallback-credit-2026-06-01"`

  - `"fallback-credit-2026-07-01"`

  - `"agent-memory-2026-07-22"`

  - `"mid-conversation-tool-changes-2026-07-01"`

  - `"compact-2026-01-12"`

  - `"computer-use-2025-11-24"`

  - `"mcp-tunnels-2026-06-22"`

  - `"structured-outputs-2025-11-13"`

  - `"task-budgets-2026-03-13"`

  - `"thinking-display-updates-2026-08-18"`

  - `"mid-conversation-output-config-2026-07-01"`

  - `"thinking-binding-controls-2026-08-01"`

  - `"mid-conversation-system-clear-at-2026-08-21"`

  - `"compact-2026-09-04"`

  - `"inline-tools-2026-09-15"`

  - `"mcp-client-2026-09-15"`

  - `"ce-plugins-2026-09-01"`

  - `"spend-limit-reads-2026-09-26"`

  - `"telemetry-destinations-2026-08-11"`

  - `"webhooks-2026-10-07"`

  - `"admin-user-sign-out-2026-10-08"`

  - `"message-threads-2026-08-12"`

  - `"analytics-usage-cost-2026-08-24"`

  - `"experimental-claude-tag-2026-10-21"`

  - `"admin-ip-allowlist-2026-10-22"`

  - `"ce-claude-code-managed-settings-2026-10-06"`

  - `"ce-connectors-2026-09-16"`

  - `"ce-project-tags-2026-10-09"`

  - `"efs-2026-10-01"`

  - `"google-managed-data-controls-2026-09-01"`

  - `"mcp-client-2026-11-21"`

  - `"platform-efs-attestation-2026-11-05"`

  - `"resumption-2026-10-08"`

  - `"thinking-display-titles-2026-12-01"`

  - `"user-profiles-billing-2026-10-01"`

- `"anthropic-workspace-id": optional string`

  Optional header to select the Workspace for this request. The value is a Workspace ID (for example, `wrkspc_011CZkZaBF1tNoB5wlCeusgy`).

  This header is needed only for credentials that can act on more than one Workspace. A credential that belongs to a specific Workspace may omit it; if the header is sent, it must match that Workspace.
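
The headers above can be assembled as curl arguments, adding the beta and Workspace headers only when they have a value. This is a sketch: `build_headers` and `HEADERS` are hypothetical names, it assumes multiple betas are sent as one comma-separated value, and the two betas shown are arbitrary picks from the list.

```bash
# Hypothetical helper: fills the HEADERS array with curl -H arguments.
# Usage: build_headers WORKSPACE_ID [BETA...]  (pass "" to omit the Workspace header)
build_headers() {
  local workspace_id="$1"
  shift
  HEADERS=(-H "anthropic-version: 2026-10-21")
  if [ "$#" -gt 0 ]; then
    # Assumption: betas are comma-separated. "$*" joins arguments with IFS.
    local IFS=,
    HEADERS+=(-H "anthropic-beta: $*")
  fi
  if [ -n "$workspace_id" ]; then
    HEADERS+=(-H "anthropic-workspace-id: $workspace_id")
  fi
}

build_headers "wrkspc_011CZkZaBF1tNoB5wlCeusgy" \
    "code-execution-2025-05-22" "context-1m-2025-08-07"
printf '%s\n' "${HEADERS[@]}"
```

Pass the result to curl as `"${HEADERS[@]}"`; the quoted array expansion keeps each header as a single argument.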

## Body parameters (form-data)

- `"files[]": array of file`

  Files to upload for the skill.

  All files must be in the same top-level directory, and the upload must include a `SKILL.md` file at the root of that directory.
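
One way to meet these layout rules is to check for `SKILL.md` first, then emit one `files[]` part per file. This sketch assumes the server reads each file's relative path from the part's `filename` and that paths contain no double quotes or backslashes. `build_file_args` and `FILE_ARGS` are hypothetical names.

```bash
# Hypothetical helper: fills FILE_ARGS with one curl -F argument per file in a skill directory.
build_file_args() {
  local dir="${1%/}" top path rel
  if [ ! -f "$dir/SKILL.md" ]; then
    echo "missing $dir/SKILL.md" >&2
    return 1
  fi
  # Name of the top-level directory, resolved so that "." also works.
  top="$(basename "$(cd "$dir" && pwd)")"
  FILE_ARGS=()
  # NUL-delimited paths keep file names with spaces intact.
  while IFS= read -r -d '' path; do
    rel="${path#"$dir"/}"
    # Assumption: the part's filename carries the path under the top-level directory.
    FILE_ARGS+=(-F "files[]=@\"${path}\";filename=\"${top}/${rel}\"")
  done < <(find "$dir" -type f -print0)
}
```

After `build_file_args ./my-skill` (a hypothetical directory), pass `"${FILE_ARGS[@]}"` to curl. The explicit `filename` matters because curl otherwise sends only the base name of each file, dropping the directory structure.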

## Returns

- `BetaSkillVersion object`

  - `type: "skill_version"`

    Object type.

    For Skill Versions, this is always `"skill_version"`.

    default: skill_version

  - `id: string`

    Unique identifier for this Skill Version. Use this ID to address the version
    in paths and to pin it in references.

  - `created_at: string`

    ISO 8601 timestamp of when the skill was created.

    format: date-time

  - `description: string`

    Description of the skill version.

    Extracted from the `SKILL.md` file in the skill upload.

  - `name: string`

    The Skill's immutable kebab-case slug, set at creation from the `name` field
    in the first upload's `SKILL.md` frontmatter (or from its enclosing
    directory). Every later upload must resolve to the same value. The slug is
    also the top-level directory of the Skill's mounted files and the base name
    of a downloaded archive.

  - `skill_id: string`

    Unique identifier for the skill.

    The format and length of IDs may change over time.
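
Since every later upload must resolve to the same `name`, a local check before uploading can catch a mismatch early. The sketch below only approximates the server's resolution: it assumes `---`-delimited frontmatter, LF line endings, an unquoted single-line `name`, and a fallback to the directory name only when `name` is absent. Both helper names are hypothetical.

```bash
# Hypothetical helper: prints the frontmatter name, or the directory name if none is set.
resolve_skill_name() {
  local dir="${1%/}" name
  # Assumption: frontmatter sits between "---" lines and name is an unquoted scalar.
  name="$(awk '
    NR == 1 && $0 != "---" { exit }  # no frontmatter block
    NR > 1 && $0 == "---" { exit }   # end of frontmatter
    /^name:/ { sub(/^name:[ \t]*/, ""); print; exit }
  ' "$dir/SKILL.md")"
  printf '%s\n' "${name:-$(basename "$dir")}"
}

# Hypothetical helper: succeeds when the upload resolves to the existing slug.
name_matches() {
  [ "$(resolve_skill_name "$1")" = "$2" ]
}
```

Compare against the `name` returned by an earlier version, for example `name_matches ./my-skill my-skill` (both values hypothetical).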

## Errors

Each code below is the value of `error.details.error_code` in the response body.

In addition to these codes, any method can return the general [HTTP errors](https://platform.claude.com/docs/en/api/errors?sdk=http).

- `claude_code_key_creator_not_member` (HTTP status 400)

  The API key belongs to the Claude Code workspace, and the user who created it is no longer a member of the organization or of that workspace.

- `cmek_key_disabled` (HTTP status 400)

  The workspace's customer-managed encryption key is disabled or revoked. Re-enable the key, then retry.

- `cmek_key_network_blocked` (HTTP status 400)

  The key management service's network access controls blocked the request to the workspace's customer-managed encryption key. The key itself may be healthy.

- `organization_on_hold` (HTTP status 400)

  Anthropic has disabled the organization for trust and safety reasons. An organization disabled for any other reason, such as billing, does not get this code. `appeal_url`, when present, is where the organization can appeal.

- `storage_quota_exceeded` (HTTP status 400)

  The organization's file storage quota is exhausted. Delete files to free up space, then retry the upload.

- `cmek_context_unavailable` (HTTP status 503)

  The workspace's encryption settings could not be read, so the request was refused. Retry in a few minutes.
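
A client can branch on these codes to decide whether to retry. In this sketch, the helper names and action labels are hypothetical, the grouping is one reading of the descriptions above, and the sample body is trimmed to the `error.details.error_code` path.

```bash
# Hypothetical helper: reads a response body on stdin and prints its error_code.
# Assumption: "error_code" appears once, as a simple string value.
error_code_of() {
  sed -n 's/.*"error_code"[[:space:]]*:[[:space:]]*"\([^"]*\)".*/\1/p'
}

# Hypothetical helper: maps an error code to an illustrative next step.
error_action() {
  case "$1" in
    cmek_context_unavailable)
      echo "retry-later" ;;     # wait a few minutes, then retry
    cmek_key_disabled | storage_quota_exceeded)
      echo "fix-then-retry" ;;  # re-enable the key or delete files first
    claude_code_key_creator_not_member | cmek_key_network_blocked | organization_on_hold)
      echo "escalate" ;;        # assumption: someone must act before a retry helps
    *)
      echo "see-http-errors" ;; # no specific code: use general HTTP error handling
  esac
}

body='{"error": {"details": {"error_code": "cmek_key_disabled"}}}'
error_action "$(error_code_of <<< "$body")"
# prints fix-then-retry
```

Where `jq` is available, `jq -r '.error.details.error_code'` is a more robust way to read the code than `sed`.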

## Example

```bash
# Repeat -F once per file; the upload must include SKILL.md.
curl "https://api.anthropic.com/v1/skills/$SKILL_ID/versions" \
    -H 'Content-Type: multipart/form-data' \
    -H 'anthropic-version: 2026-10-21' \
    -H "Authorization: Bearer $ANTHROPIC_API_KEY" \
    -F 'files[]=@/path/to/file'
```

### Response (200)

```json
{
  "id": "id",
  "created_at": "2024-10-30T23:58:27.427722Z",
  "description": "description",
  "name": "name",
  "skill_id": "skill_01JAbcdefghijklmnopqrstuvw",
  "type": "skill_version"
}
```
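
The returned `id` is the value to keep for pinning this version later. A minimal sketch of reading it, assuming a flat JSON object whose requested field has no escaped quotes; `json_string_field` is a hypothetical helper, and the sample is an abbreviated copy of the response above.

```bash
# Hypothetical helper: prints the string value of a field from flat JSON on stdin.
# Assumption: the field's value contains no escaped double quotes.
json_string_field() {
  sed -n "s/.*\"$1\"[[:space:]]*:[[:space:]]*\"\([^\"]*\)\".*/\1/p"
}

response='{"id": "id", "skill_id": "skill_01JAbcdefghijklmnopqrstuvw", "type": "skill_version"}'

# Confirm the object type before using its fields.
if [ "$(json_string_field type <<< "$response")" = "skill_version" ]; then
  VERSION_ID="$(json_string_field id <<< "$response")"
  echo "$VERSION_ID"
  # prints id
fi
```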

## Example (Claude Platform on AWS)

```bash
curl "https://aws-external-anthropic.$AWS_REGION.api.aws/v1/skills/$SKILL_ID/versions" \
    -H 'Content-Type: multipart/form-data' \
    -H 'anthropic-version: 2026-10-21' \
    -H "Authorization: Bearer $ANTHROPIC_AWS_API_KEY" \
    -H "anthropic-workspace-id: $ANTHROPIC_AWS_WORKSPACE_ID" \
    -F 'files[]=@/path/to/file'
```

## Example (Google Cloud, Anthropic managed)

```bash
curl "https://claude.googleapis.com/v1/projects/$ANTHROPIC_GOOGLE_CLOUD_PROJECT/locations/global/workspaces/$ANTHROPIC_GOOGLE_CLOUD_WORKSPACE_ID/invoke/v1/skills/$SKILL_ID/versions" \
    -H 'Content-Type: multipart/form-data' \
    -H 'anthropic-version: 2026-10-21' \
    -H "Authorization: Bearer $(gcloud auth application-default print-access-token)" \
    -F 'files[]=@/path/to/file'
```

## Example (Microsoft Foundry)

```bash
curl "https://$ANTHROPIC_FOUNDRY_RESOURCE.services.ai.azure.com/anthropic/v1/skills/$SKILL_ID/versions" \
    -H 'Content-Type: multipart/form-data' \
    -H 'anthropic-version: 2026-10-21' \
    -H "api-key: $ANTHROPIC_FOUNDRY_API_KEY" \
    -F 'files[]=@/path/to/file'
```
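
The four examples differ only in base URL and in their authentication and Workspace headers, so a script that targets several platforms can select those in one place. In this sketch, the URLs, headers, and environment variables come from the examples on this page; the function names and platform labels are hypothetical.

```bash
# Hypothetical helper: sets BASE_URL and PLATFORM_HEADERS for a platform label.
configure_platform() {
  case "$1" in
    anthropic)
      BASE_URL="https://api.anthropic.com"
      PLATFORM_HEADERS=(-H "Authorization: Bearer $ANTHROPIC_API_KEY") ;;
    aws)
      BASE_URL="https://aws-external-anthropic.$AWS_REGION.api.aws"
      PLATFORM_HEADERS=(-H "Authorization: Bearer $ANTHROPIC_AWS_API_KEY"
                        -H "anthropic-workspace-id: $ANTHROPIC_AWS_WORKSPACE_ID") ;;
    google)
      BASE_URL="https://claude.googleapis.com/v1/projects/$ANTHROPIC_GOOGLE_CLOUD_PROJECT/locations/global/workspaces/$ANTHROPIC_GOOGLE_CLOUD_WORKSPACE_ID/invoke"
      PLATFORM_HEADERS=(-H "Authorization: Bearer $(gcloud auth application-default print-access-token)") ;;
    foundry)
      BASE_URL="https://$ANTHROPIC_FOUNDRY_RESOURCE.services.ai.azure.com/anthropic"
      PLATFORM_HEADERS=(-H "api-key: $ANTHROPIC_FOUNDRY_API_KEY") ;;
    *)
      echo "unknown platform: $1" >&2
      return 1 ;;
  esac
}

# Hypothetical helper. Usage: create_skill_version PLATFORM SKILL_ID CURL_FORM_ARGS...
create_skill_version() {
  local platform="$1" skill_id="$2"
  shift 2
  configure_platform "$platform" || return 1
  # curl sets the multipart/form-data Content-Type itself when -F is used.
  curl "$BASE_URL/v1/skills/$skill_id/versions" \
      -H 'anthropic-version: 2026-10-21' \
      "${PLATFORM_HEADERS[@]}" \
      "$@"
}
```

For example, `create_skill_version foundry "$SKILL_ID" -F 'files[]=@/path/to/file'` sends a request equivalent to the Microsoft Foundry example.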