---
title: Create Tunnel
url: https://platform.claude.com/docs/en/api/beta/tunnels/create
---

# Create Tunnel

**POST** `/v1/tunnels`

The Tunnels API is in research preview. It requires the `anthropic-beta: mcp-tunnels-2026-06-22` header and may change without a deprecation period. It supersedes the Admin API endpoints at `/v1/organizations/tunnels`, which remain available during a migration window.

Creates a tunnel. Creation allocates a fresh hostname and provisions the tunnel. It is not idempotent, so each successful request creates a separate tunnel. The new tunnel rejects MCP traffic until at least one CA certificate is added.
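
Because creation is not idempotent, a script that runs more than once can leave duplicate tunnels behind. One possible client-side guard is to save the first successful response and reuse it. This is a minimal sketch, not part of the API: the function name `create_tunnel_once` and the state-file approach are assumptions, and the headers are the ones used in this page's example request.

```bash
# Hypothetical helper (not part of the API): create a tunnel only if no
# saved response exists at the given path, then print the response JSON.
create_tunnel_once() {
  local state_file="$1"

  # Reuse the earlier response instead of allocating another hostname.
  if [ -s "$state_file" ]; then
    cat "$state_file"
    return 0
  fi

  # --fail makes curl exit non-zero on HTTP errors. Writing to a temporary
  # file keeps a failed request from being saved as a success.
  if ! curl --fail --silent --show-error https://api.anthropic.com/v1/tunnels \
      -H 'Content-Type: application/json' \
      -H 'anthropic-version: 2026-10-21' \
      -H 'anthropic-beta: mcp-tunnels-2026-06-22' \
      -H "Authorization: Bearer $ANTHROPIC_API_KEY" \
      -d '{}' > "$state_file.tmp"; then
    rm -f "$state_file.tmp"
    return 1
  fi

  mv "$state_file.tmp" "$state_file"
  cat "$state_file"
}
```

Call it as `create_tunnel_once tunnel.json`. The guard only covers reruns after a success: if the connection drops after the server has processed the request, a tunnel may exist even though nothing was saved.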

## Headers

- `"anthropic-version": optional string`

  The version of the Claude API you want to use.

  Read more in the [versioning and version history documentation](https://platform.claude.com/docs/en/api/versioning?sdk=http).

- `"anthropic-beta": optional array of AnthropicBeta`

  Although the header is typed as optional, this endpoint is in beta, so requests must send `mcp-tunnels-2026-06-22` in this header.

  - `string`

  - `"computer-use-2024-10-22"`

  - `"computer-use-2025-01-24"`

  - `"output-128k-2025-02-19"`

  - `"mcp-client-2025-04-04"`

  - `"mcp-client-2025-11-20"`

  - `"dev-full-thinking-2025-05-14"`

  - `"interleaved-thinking-2025-05-14"`

  - `"code-execution-2025-05-22"`

  - `"context-1m-2025-08-07"`

  - `"context-management-2025-06-27"`

  - `"model-context-window-exceeded-2025-08-26"`

  - `"fast-mode-2026-02-01"`

  - `"output-300k-2026-03-24"`

  - `"user-profiles-2026-03-24"`

  - `"user-profiles-2026-08-18"`

  - `"user-profiles-2026-09-04"`

  - `"advisor-tool-2026-03-01"`

  - `"managed-agents-2026-04-01"`

  - `"dreaming-2026-04-21"`

  - `"thinking-token-count-2026-05-13"`

  - `"server-side-fallback-2026-06-01"`

  - `"server-side-fallback-2026-07-01"`

  - `"fallback-credit-2026-06-01"`

  - `"fallback-credit-2026-07-01"`

  - `"agent-memory-2026-07-22"`

  - `"mid-conversation-tool-changes-2026-07-01"`

  - `"compact-2026-01-12"`

  - `"computer-use-2025-11-24"`

  - `"mcp-tunnels-2026-06-22"`

  - `"structured-outputs-2025-11-13"`

  - `"task-budgets-2026-03-13"`

  - `"thinking-display-updates-2026-08-18"`

  - `"mid-conversation-output-config-2026-07-01"`

  - `"thinking-binding-controls-2026-08-01"`

  - `"mid-conversation-system-clear-at-2026-08-21"`

  - `"compact-2026-09-04"`

  - `"inline-tools-2026-09-15"`

  - `"mcp-client-2026-09-15"`

  - `"ce-plugins-2026-09-01"`

  - `"spend-limit-reads-2026-09-26"`

  - `"telemetry-destinations-2026-08-11"`

  - `"webhooks-2026-10-07"`

  - `"admin-user-sign-out-2026-10-08"`

  - `"message-threads-2026-08-12"`

  - `"analytics-usage-cost-2026-08-24"`

  - `"experimental-claude-tag-2026-10-21"`

  - `"admin-ip-allowlist-2026-10-22"`

  - `"ce-claude-code-managed-settings-2026-10-06"`

  - `"ce-connectors-2026-09-16"`

  - `"ce-project-tags-2026-10-09"`

  - `"efs-2026-10-01"`

  - `"google-managed-data-controls-2026-09-01"`

  - `"mcp-client-2026-11-21"`

  - `"platform-efs-attestation-2026-11-05"`

  - `"resumption-2026-10-08"`

  - `"thinking-display-titles-2026-12-01"`

  - `"user-profiles-billing-2026-10-01"`

- `"anthropic-workspace-id": optional string`

  Selects the Workspace for this request. The value is a Workspace ID (for example, `wrkspc_011CZkZaBF1tNoB5wlCeusgy`).

  Only needed for credentials that can act on more than one Workspace. A credential that belongs to a specific Workspace may omit it; if sent, it must match that Workspace.
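
The header rules above can be collected in one place so that the beta flag is always sent and the Workspace header is added only when needed. A minimal sketch, assuming a hypothetical helper named `tunnel_headers` and the version and authorization values from this page's example request:

```bash
# Hypothetical helper: print one request header per line.
# The optional first argument is a Workspace ID.
tunnel_headers() {
  printf '%s\n' \
    'Content-Type: application/json' \
    'anthropic-version: 2026-10-21' \
    'anthropic-beta: mcp-tunnels-2026-06-22' \
    "Authorization: Bearer $ANTHROPIC_API_KEY"

  # Only needed for credentials that can act on more than one Workspace.
  if [ -n "${1:-}" ]; then
    printf 'anthropic-workspace-id: %s\n' "$1"
  fi
}
```

curl 7.55.0 and later can read headers from standard input with `-H @-`, so a request could look like `tunnel_headers wrkspc_011CZkZaBF1tNoB5wlCeusgy | curl -H @- -d '{}' https://api.anthropic.com/v1/tunnels`.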

## Body parameters

- `display_name: optional string or null`

  Optional human-readable name for the tunnel (1-255 characters).

  minLength: 1, maxLength: 255
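
The length limits can be checked before the request is sent. This sketch builds the request body under a few assumptions: the name `tunnel_body` is hypothetical, rejecting control characters is a simplification of this helper rather than a documented API rule, and the server may count characters differently than the shell does.

```bash
# Hypothetical helper: print a JSON request body for Create Tunnel.
# With no argument, display_name is omitted.
tunnel_body() {
  if [ "$#" -eq 0 ]; then
    printf '{}\n'
    return 0
  fi

  local name="$1" escaped

  # Enforce minLength 1 and maxLength 255.
  # Assumption: ${#name} (locale-dependent) matches the server's count.
  if [ "${#name}" -lt 1 ] || [ "${#name}" -gt 255 ]; then
    echo 'display_name must be 1-255 characters' >&2
    return 1
  fi

  # Simplification: reject control characters instead of JSON-escaping them.
  case "$name" in
    *[[:cntrl:]]*)
      echo 'display_name contains control characters' >&2
      return 1
      ;;
  esac

  # Escape backslashes first, then double quotes.
  escaped=$(printf '%s' "$name" | sed -e 's/\\/\\\\/g' -e 's/"/\\"/g')
  printf '{"display_name":"%s"}\n' "$escaped"
}
```

For example, `tunnel_body 'Internal MCP servers'` prints `{"display_name":"Internal MCP servers"}`, while an empty string is rejected because it is shorter than `minLength`.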

## Returns

- `BetaTunnel object`

  An MCP tunnel.

  - `type: "tunnel"`

  - `id: string`

    Unique identifier for the tunnel, prefixed with `tnl_`.

  - `archived_at: string or null`

    RFC 3339 datetime string indicating when the tunnel was archived. Null if it is not archived.

    format: date-time

  - `created_at: string`

    RFC 3339 datetime string indicating when the tunnel was created.

    format: date-time

  - `display_name: string or null`

    Human-readable name for the tunnel (1-255 characters). Null if unset or withheld.

  - `domain: string`

    Anthropic-assigned hostname for the tunnel. MCP server URLs whose host is a subdomain of this value are routed through the tunnel. Globally unique and never reused, even after the tunnel is archived.
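
The routing rule for `domain` can be sketched as a host suffix check, which may help when sanity-checking an MCP server URL. The function name `routes_through_tunnel` and the example hostnames are hypothetical, and reading "subdomain" as excluding `domain` itself is an assumption.

```bash
# Hypothetical helper: succeed if the URL's host is a subdomain of the
# tunnel's domain. Usage: routes_through_tunnel URL DOMAIN
routes_through_tunnel() {
  local host domain
  host="${1#*://}"        # drop the scheme
  host="${host%%[/?#]*}"  # drop the path, query, and fragment
  host="${host##*@}"      # drop any userinfo
  host="${host%%:*}"      # drop the port

  # Hostnames are case-insensitive, so compare in lowercase.
  host=$(printf '%s' "$host" | tr '[:upper:]' '[:lower:]')
  domain=$(printf '%s' "$2" | tr '[:upper:]' '[:lower:]')

  # Assumption: the bare domain itself does not count as a subdomain.
  case "$host" in
    ?*."$domain") return 0 ;;
    *) return 1 ;;
  esac
}
```

With a hypothetical `domain` of `tunnel.example.com`, `https://docs.tunnel.example.com/mcp` matches. Requiring the dot before the suffix keeps a lookalike host such as `eviltunnel.example.com` from matching.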

## Example

```bash
# Create a named tunnel. Requires ANTHROPIC_API_KEY to be set in the environment.
curl https://api.anthropic.com/v1/tunnels \
    -H 'Content-Type: application/json' \
    -H 'anthropic-version: 2026-10-21' \
    -H 'anthropic-beta: mcp-tunnels-2026-06-22' \
    -H "Authorization: Bearer $ANTHROPIC_API_KEY" \
    -d '{
          "display_name": "Internal MCP servers"
        }'
```

### Response (200)

```json
{
  "id": "id",
  "archived_at": "2019-12-27T18:11:19.117Z",
  "created_at": "2019-12-27T18:11:19.117Z",
  "display_name": "display_name",
  "domain": "domain",
  "type": "tunnel"
}
```