---
title: Create Tunnel Certificate
url: https://platform.claude.com/docs/en/api/beta/tunnels/certificates/create
---

# Create Tunnel Certificate

**POST** `/v1/tunnels/{tunnel_id}/certificates`

The Tunnels API is in research preview. It requires the `anthropic-beta: mcp-tunnels-2026-06-22` header and may change without a deprecation period. It supersedes the Admin API endpoints at `/v1/organizations/tunnels`, which remain available during a migration window.

Registers a public CA certificate on a tunnel. Anthropic verifies the gateway's server certificate against this CA when it terminates the inner TLS session. A tunnel holds at most two non-archived certificates.
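
The trust relationship can be rehearsed locally with the `openssl` CLI. This is a minimal sketch that creates a CA, signs a gateway server certificate with it, and verifies the chain. The file names are illustrative. The CA extensions are set explicitly so the certificate satisfies the certificate requirements, and the server certificate is issued for the tunnel domain. Set `TUNNEL_DOMAIN` to your tunnel domain before running it.

```bash
# Work in a scratch directory. The file names below are hypothetical.
cd "$(mktemp -d)" || exit 1

# CA settings: a self-signed certificate marked as a CA.
cat > ca.cnf <<'EOF'
[req]
distinguished_name = dn
x509_extensions = v3_ca
prompt = no
[dn]
CN = example-tunnel-ca
[v3_ca]
basicConstraints = critical,CA:TRUE
keyUsage = critical,keyCertSign,cRLSign
subjectKeyIdentifier = hash
EOF

# Create the CA key (ca.key) and the CA certificate (ca.pem).
openssl req -x509 -newkey rsa:2048 -nodes -config ca.cnf -days 365 \
    -keyout ca.key -out ca.pem

# Create the gateway key and a signing request for the tunnel domain.
openssl req -new -newkey rsa:2048 -nodes -config ca.cnf \
    -subj "/CN=${TUNNEL_DOMAIN}" -keyout gateway.key -out gateway.csr

# Sign the request with the CA to produce the server certificate.
printf '%s\n' "subjectAltName=DNS:${TUNNEL_DOMAIN},DNS:*.${TUNNEL_DOMAIN}" \
    'authorityKeyIdentifier=keyid,issuer' \
    'extendedKeyUsage=serverAuth' > gateway.ext
openssl x509 -req -in gateway.csr -CA ca.pem -CAkey ca.key -CAcreateserial \
    -days 90 -extfile gateway.ext -out gateway.pem

# Check that the server certificate chains to the CA.
openssl verify -CAfile ca.pem gateway.pem
```

In this setup `ca.pem` is the file to register, the gateway serves `gateway.pem`, and both `.key` files stay out of the request.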

## Path parameters

- `tunnel_id: string`

  ID of the tunnel (`tnl_...`).

## Headers

- `"anthropic-version": optional string`

  The version of the Claude API you want to use.

  Read more about [versioning and our version history](https://platform.claude.com/docs/en/api/versioning?sdk=http).

- `"anthropic-beta": optional array of AnthropicBeta`

  This endpoint is in beta: although the header's type is marked optional, requests must include `mcp-tunnels-2026-06-22` in it.

  - `string`

  - `"computer-use-2024-10-22"`

  - `"computer-use-2025-01-24"`

  - `"output-128k-2025-02-19"`

  - `"mcp-client-2025-04-04"`

  - `"mcp-client-2025-11-20"`

  - `"dev-full-thinking-2025-05-14"`

  - `"interleaved-thinking-2025-05-14"`

  - `"code-execution-2025-05-22"`

  - `"context-1m-2025-08-07"`

  - `"context-management-2025-06-27"`

  - `"model-context-window-exceeded-2025-08-26"`

  - `"fast-mode-2026-02-01"`

  - `"output-300k-2026-03-24"`

  - `"user-profiles-2026-03-24"`

  - `"user-profiles-2026-08-18"`

  - `"user-profiles-2026-09-04"`

  - `"advisor-tool-2026-03-01"`

  - `"managed-agents-2026-04-01"`

  - `"dreaming-2026-04-21"`

  - `"thinking-token-count-2026-05-13"`

  - `"server-side-fallback-2026-06-01"`

  - `"server-side-fallback-2026-07-01"`

  - `"fallback-credit-2026-06-01"`

  - `"fallback-credit-2026-07-01"`

  - `"agent-memory-2026-07-22"`

  - `"mid-conversation-tool-changes-2026-07-01"`

  - `"compact-2026-01-12"`

  - `"computer-use-2025-11-24"`

  - `"mcp-tunnels-2026-06-22"`

  - `"structured-outputs-2025-11-13"`

  - `"task-budgets-2026-03-13"`

  - `"thinking-display-updates-2026-08-18"`

  - `"mid-conversation-output-config-2026-07-01"`

  - `"thinking-binding-controls-2026-08-01"`

  - `"mid-conversation-system-clear-at-2026-08-21"`

  - `"compact-2026-09-04"`

  - `"inline-tools-2026-09-15"`

  - `"mcp-client-2026-09-15"`

  - `"ce-plugins-2026-09-01"`

  - `"spend-limit-reads-2026-09-26"`

  - `"telemetry-destinations-2026-08-11"`

  - `"webhooks-2026-10-07"`

  - `"admin-user-sign-out-2026-10-08"`

  - `"message-threads-2026-08-12"`

  - `"analytics-usage-cost-2026-08-24"`

  - `"experimental-claude-tag-2026-10-21"`

  - `"admin-ip-allowlist-2026-10-22"`

  - `"ce-claude-code-managed-settings-2026-10-06"`

  - `"ce-connectors-2026-09-16"`

  - `"ce-project-tags-2026-10-09"`

  - `"efs-2026-10-01"`

  - `"google-managed-data-controls-2026-09-01"`

  - `"mcp-client-2026-11-21"`

  - `"platform-efs-attestation-2026-11-05"`

  - `"resumption-2026-10-08"`

  - `"thinking-display-titles-2026-12-01"`

  - `"user-profiles-billing-2026-10-01"`

- `"anthropic-workspace-id": optional string`

  Optional header to select the Workspace for this request. The value is a Workspace ID (for example, `wrkspc_011CZkZaBF1tNoB5wlCeusgy`).

  Only needed for credentials that can act on more than one Workspace. A credential that belongs to a specific Workspace may omit it; if sent, it must match that Workspace.
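
The header rules above can be sketched as a small shell helper that always sends the beta value and adds the Workspace header only when an ID is supplied. The function name `tunnel_headers` is hypothetical, the version value is copied from the example request on this page, and authentication is left out.

```bash
# Hypothetical helper: prints one request header per line.
# $1 (optional): Workspace ID, for credentials that span several Workspaces.
tunnel_headers() {
  echo 'Content-Type: application/json'
  echo 'anthropic-version: 2026-10-21'
  echo 'anthropic-beta: mcp-tunnels-2026-06-22'
  if [ -n "${1:-}" ]; then
    echo "anthropic-workspace-id: $1"
  fi
}

# Print the headers for a request scoped to one Workspace.
tunnel_headers wrkspc_011CZkZaBF1tNoB5wlCeusgy
```

Saving the output to a file lets `curl` 7.55.0 or later read it with `-H @headers.txt`.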

## Body parameters

- `ca_certificate_pem: string`

  PEM-encoded X.509 CA certificate. Must contain exactly one certificate and no private-key material. Maximum 8 KB.

  maxLength: 8192
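
These constraints can be checked locally before sending the request. The sketch below is a client-side approximation, not the server's validation: `check_ca_pem` is a hypothetical name, it inspects only the PEM markers and the file size, and it assumes an ASCII file so that bytes equal characters.

```bash
# Hypothetical pre-flight check. Returns 0 if the file passes, 1 otherwise.
# It does not parse the certificate or confirm that it is a CA.
check_ca_pem() {
  file=$1
  if [ ! -r "$file" ]; then
    echo "cannot read $file" >&2
    return 1
  fi

  # Exactly one certificate block.
  certs=$(grep -c -e '-----BEGIN CERTIFICATE-----' "$file" || true)
  if [ "$certs" -ne 1 ]; then
    echo "expected exactly one certificate, found $certs" >&2
    return 1
  fi

  # No private-key block (matches RSA, EC, PKCS#8, and encrypted labels).
  if grep -q 'PRIVATE KEY-----' "$file"; then
    echo "private-key material found" >&2
    return 1
  fi

  # At most 8192 bytes (assumes ASCII, so bytes equal characters).
  size=$(wc -c < "$file")
  if [ "$size" -gt 8192 ]; then
    echo "file is $size bytes; the limit is 8192" >&2
    return 1
  fi
}
```

For example, `check_ca_pem ca.pem` rejects a bundle of several certificates or a file that also holds the CA key.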

## Returns

- `BetaTunnelCertificate object`

  A CA certificate attached to a tunnel.

  - `type: "tunnel_certificate"`

  - `id: string`

    Unique identifier for the certificate, prefixed with `tcrt_`.

  - `archived_at: string or null`

    RFC 3339 datetime string indicating when the certificate was archived, or `null` if it is still in the trusted set.

    format: date-time

  - `created_at: string`

    RFC 3339 datetime string indicating when the certificate was registered.

    format: date-time

  - `expires_at: string or null`

    RFC 3339 datetime string indicating when the certificate expires, or `null` if it does not expire.

    format: date-time

  - `fingerprint: string`

    Lowercase hex SHA-256 fingerprint of the certificate's DER encoding.

  - `tunnel_id: string`

    ID of the tunnel the certificate is registered against.
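
To confirm that the registered certificate matches a local file, you can recompute `fingerprint` and compare the two values. A PEM body is the base64 form of the DER encoding, so a minimal sketch decodes it and hashes the bytes. The name `pem_fingerprint` is hypothetical, and the sketch assumes GNU coreutils and a file with a single certificate.

```bash
# Hypothetical helper: prints the lowercase hex SHA-256 of the DER bytes.
# Steps: keep the certificate block, drop its marker lines and carriage
# returns, decode base64 to DER, hash, and keep only the digest column.
pem_fingerprint() {
  sed -n '/-----BEGIN CERTIFICATE-----/,/-----END CERTIFICATE-----/p' "$1" \
    | grep -v -e '-----' \
    | tr -d '\r' \
    | base64 -d \
    | sha256sum \
    | cut -d ' ' -f 1
}
```

Run it as `pem_fingerprint ca.pem`. Hashing the PEM file directly gives a different digest, and `openssl x509 -fingerprint -sha256` prints the same digest in uppercase with colons, so normalize that output before comparing.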

## Example

```bash
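# Requires TUNNEL_ID and ANTHROPIC_API_KEY to be set in the environment.
# Replace the placeholder body value with the PEM text of the CA certificate.
curl "https://api.anthropic.com/v1/tunnels/$TUNNEL_ID/certificates" \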
    -H 'Content-Type: application/json' \
    -H 'anthropic-version: 2026-10-21' \
    -H 'anthropic-beta: mcp-tunnels-2026-06-22' \
    -H "Authorization: Bearer $ANTHROPIC_API_KEY" \
    -d '{
          "ca_certificate_pem": "ca_certificate_pem"
        }'
```
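
A PEM certificate spans several lines, and a JSON string cannot contain raw line breaks, so each one must be sent as `\n`. One way to build the request body from a file is sketched below. The name `pem_to_body` is hypothetical, and the sketch assumes the certificate block holds only base64 text and marker lines, which need no other JSON escaping.

```bash
# Hypothetical helper: prints the JSON request body for a PEM file.
pem_to_body() {
  # Keep only the certificate block, drop carriage returns, and end each
  # line with a literal backslash-n instead of a real line break.
  escaped=$(sed -n '/-----BEGIN CERTIFICATE-----/,/-----END CERTIFICATE-----/p' "$1" \
    | tr -d '\r' \
    | awk '{ printf "%s\\n", $0 }')
  printf '{"ca_certificate_pem": "%s"}\n' "$escaped"
}
```

Pass the result to `curl` with `-d "$(pem_to_body ca.pem)"`, where `ca.pem` is an assumed file name.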

### Response (200)

```json
{
  "id": "id",
  "archived_at": "2019-12-27T18:11:19.117Z",
  "created_at": "2019-12-27T18:11:19.117Z",
  "expires_at": "2019-12-27T18:11:19.117Z",
  "fingerprint": "fingerprint",
  "tunnel_id": "tunnel_id",
  "type": "tunnel_certificate"
}
```