---
title: Create Tunnel Certificate
url: https://platform.claude.com/docs/en/api/beta/organization/mcp_tunnels/tunnel_certificates/create
---

# Create Tunnel Certificate

**POST** `/v1/organizations/tunnels/{tunnel_id}/certificates`

**Deprecated.** This Admin API endpoint is superseded by `/v1/tunnels` on the Claude API and will be removed after a migration window. New integrations should use [`/v1/tunnels`](https://platform.claude.com/docs/en/api/beta/tunnels?sdk=http) with the `anthropic-beta: mcp-tunnels-2026-06-22` header and a Workload Identity Federation (WIF) token carrying the `workspace:manage_tunnels` scope. During the migration window, existing integrations continue to work with the `anthropic-beta: mcp-tunnels-2026-05-19` header and the `org:manage_tunnels` scope.

Register a public CA certificate for the tunnel.

Anthropic verifies the gateway's server certificate against this CA
when it terminates the inner TLS session. The PEM body must contain
exactly one X.509 certificate and no private-key material. A tunnel
holds at most two non-archived certificates.

## Path parameters

- `tunnel_id: string`

  ID of the Tunnel.

## Headers

- `"anthropic-version": optional string`

  The version of the Claude API you want to use.

  Read more about [versioning and our version history](https://platform.claude.com/docs/en/api/versioning?sdk=http).

- `"anthropic-beta": array of AnthropicBeta`

  This endpoint is in beta: requests must send `mcp-tunnels-2026-05-19` in this header. That value is not among the named values in this list; pass it as a plain `string`.

  - `string`

  - `"computer-use-2024-10-22"`

  - `"computer-use-2025-01-24"`

  - `"output-128k-2025-02-19"`

  - `"mcp-client-2025-04-04"`

  - `"mcp-client-2025-11-20"`

  - `"dev-full-thinking-2025-05-14"`

  - `"interleaved-thinking-2025-05-14"`

  - `"code-execution-2025-05-22"`

  - `"context-1m-2025-08-07"`

  - `"context-management-2025-06-27"`

  - `"model-context-window-exceeded-2025-08-26"`

  - `"fast-mode-2026-02-01"`

  - `"output-300k-2026-03-24"`

  - `"user-profiles-2026-03-24"`

  - `"user-profiles-2026-08-18"`

  - `"user-profiles-2026-09-04"`

  - `"advisor-tool-2026-03-01"`

  - `"managed-agents-2026-04-01"`

  - `"dreaming-2026-04-21"`

  - `"thinking-token-count-2026-05-13"`

  - `"server-side-fallback-2026-06-01"`

  - `"server-side-fallback-2026-07-01"`

  - `"fallback-credit-2026-06-01"`

  - `"fallback-credit-2026-07-01"`

  - `"agent-memory-2026-07-22"`

  - `"mid-conversation-tool-changes-2026-07-01"`

  - `"compact-2026-01-12"`

  - `"computer-use-2025-11-24"`

  - `"mcp-tunnels-2026-06-22"`

  - `"structured-outputs-2025-11-13"`

  - `"task-budgets-2026-03-13"`

  - `"thinking-display-updates-2026-08-18"`

  - `"mid-conversation-output-config-2026-07-01"`

  - `"thinking-binding-controls-2026-08-01"`

  - `"mid-conversation-system-clear-at-2026-08-21"`

  - `"compact-2026-09-04"`

  - `"inline-tools-2026-09-15"`

  - `"mcp-client-2026-09-15"`

  - `"ce-plugins-2026-09-01"`

  - `"spend-limit-reads-2026-09-26"`

  - `"telemetry-destinations-2026-08-11"`

  - `"webhooks-2026-10-07"`

  - `"admin-user-sign-out-2026-10-08"`

  - `"message-threads-2026-08-12"`

  - `"analytics-usage-cost-2026-08-24"`

  - `"experimental-claude-tag-2026-10-21"`

  - `"admin-ip-allowlist-2026-10-22"`

  - `"ce-claude-code-managed-settings-2026-10-06"`

  - `"ce-connectors-2026-09-16"`

  - `"ce-project-tags-2026-10-09"`

  - `"efs-2026-10-01"`

  - `"google-managed-data-controls-2026-09-01"`

  - `"mcp-client-2026-11-21"`

  - `"platform-efs-attestation-2026-11-05"`

  - `"resumption-2026-10-08"`

  - `"thinking-display-titles-2026-12-01"`

  - `"user-profiles-billing-2026-10-01"`

## Body parameters

- `ca_certificate_pem: string`

  PEM-encoded X.509 CA certificate. Must contain exactly one certificate and
  no private-key material.

  maxLength: 8192
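
These constraints can be checked locally before you send a request. The following is a minimal sketch; `check_ca_pem` is a hypothetical helper, and it assumes the PEM file is plain ASCII, so that its byte count matches the length compared against `maxLength`.

```bash
# Hypothetical helper: check a PEM file against the documented body constraints.
check_ca_pem() {
  local file="$1" certs size

  if [ ! -r "$file" ]; then
    echo "cannot read $file" >&2
    return 1
  fi

  # Exactly one certificate block (grep -c counts matching lines).
  certs=$(grep -c -- '-----BEGIN CERTIFICATE-----' "$file" || true)
  if [ "$certs" -ne 1 ]; then
    echo "expected exactly 1 certificate, found $certs" >&2
    return 1
  fi

  # No private-key blocks (for example PRIVATE KEY, RSA PRIVATE KEY, EC PRIVATE KEY).
  if grep -q -- '-----BEGIN .*PRIVATE KEY-----' "$file"; then
    echo "file contains private-key material" >&2
    return 1
  fi

  # Assumption: the file is ASCII, so bytes equal characters.
  size=$(wc -c < "$file")
  if [ "$size" -gt 8192 ]; then
    echo "file exceeds 8192 characters" >&2
    return 1
  fi
}
```

Run it as `check_ca_pem ca.pem`. It inspects only the PEM framing and size; it does not parse the certificate or confirm that it is a CA certificate.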

## Returns

- `BetaOrganizationTunnelCertificate object`

  - `type: "tunnel_certificate"`

    Object type. Always `tunnel_certificate` for Tunnel Certificates.

    default: tunnel_certificate

  - `id: string`

    ID of the Tunnel Certificate.

  - `archived_at: string or null`

    RFC 3339 datetime string indicating when the certificate was archived, or
    `null` if it is not archived.

    format: date-time

  - `created_at: string`

    RFC 3339 datetime string indicating when the certificate was registered.

    format: date-time

  - `expires_at: string or null`

    RFC 3339 datetime string indicating when the certificate expires, or
    `null` if it does not expire.

    format: date-time

  - `fingerprint: string`

    The certificate's SHA-256 fingerprint, as a lowercase hex string.

  - `tunnel_id: string`

    ID of the Tunnel this certificate is registered against.
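
To confirm that the registered certificate is the one you uploaded, you can compare the returned `fingerprint` with one computed locally. This is a minimal sketch, assuming the fingerprint is the SHA-256 digest of the DER-encoded certificate (the usual convention, which this page does not state). `pem_fingerprint` is a hypothetical helper that relies on GNU coreutils `base64` and `sha256sum`.

```bash
# Hypothetical helper: print the lowercase hex SHA-256 of a PEM certificate.
# Assumption: the API hashes the DER bytes, not the PEM text.
pem_fingerprint() {
  # Keep the certificate block, drop its BEGIN/END lines, decode the base64
  # body to DER, hash it, and keep only the digest column.
  sed -n '/-----BEGIN CERTIFICATE-----/,/-----END CERTIFICATE-----/p' "$1" \
    | grep -v -- '-----' \
    | tr -d '\r\n' \
    | base64 -d \
    | sha256sum \
    | cut -d ' ' -f 1
}
```

`openssl x509 -in ca.pem -noout -fingerprint -sha256` reports the same digest, but in uppercase with colon separators, so normalize it before comparing.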

## Errors

In addition to the codes listed here, this method can return any of the general [HTTP errors](https://platform.claude.com/docs/en/api/errors?sdk=http).

Each code below is the value of `error.details.error_code` in the response body.

- `sandbox_egress_restricted` (HTTP status 403)

  The request came from a Claude sandbox with restricted network access, and such sandboxes are not allowed to call this endpoint. Send the request from outside the sandbox, or from a sandbox with unrestricted network access.
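
A script can distinguish this error from other 403 responses by checking both the status and the error code. The sketch below uses a hypothetical helper, `is_sandbox_egress_restricted`, and a loose text match in place of a JSON parser; it assumes the `error_code` key and its value appear on the same line of the response body.

```bash
# Hypothetical helper: succeed only for the sandbox_egress_restricted error.
# Arguments: HTTP status code, response body.
is_sandbox_egress_restricted() {
  local status="$1" body="$2"

  [ "$status" = "403" ] || return 1

  # Loose text match on the key/value pair; this does not parse the JSON.
  printf '%s\n' "$body" \
    | grep -Eq '"error_code"[[:space:]]*:[[:space:]]*"sandbox_egress_restricted"'
}
```

If `jq` is available, `jq -r '.error.details.error_code'` reads the exact field and is the stricter choice. Retrying from the same sandbox will not clear this error.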

## Example

```bash
curl "https://api.anthropic.com/v1/organizations/tunnels/$TUNNEL_ID/certificates" \
    -H 'Content-Type: application/json' \
    -H 'anthropic-version: 2026-10-21' \
    -H 'anthropic-beta: mcp-tunnels-2026-05-19' \
    -H "Authorization: Bearer $ANTHROPIC_API_KEY" \
    -d '{
          "ca_certificate_pem": "-----BEGIN CERTIFICATE-----\nMIIBexampleEXAMPLEexampleEXAMPLEexampleEXAMPLEexampleEXAMPLEexa\n...illustrative placeholder, not a real certificate...\n-----END CERTIFICATE-----\n"
        }'
```
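
A real certificate usually lives in a multi-line file, and its line breaks must be escaped as `\n` inside the JSON string. The following is a minimal sketch of that step; `cert_request_body` and `create_tunnel_certificate` are hypothetical helpers, and the URL and headers are the same as in the request above.

```bash
# Hypothetical helper: print the JSON request body for a PEM file.
# Only lines inside CERTIFICATE blocks are copied. Assumption: those lines hold
# only base64 and the BEGIN/END markers, so only line breaks need escaping.
cert_request_body() {
  awk '
    BEGIN { printf "{\"ca_certificate_pem\": \"" }
    /-----BEGIN CERTIFICATE-----/,/-----END CERTIFICATE-----/ {
      sub(/\r$/, "")
      printf "%s%s", $0, "\\n"
    }
    END { print "\"}" }
  ' "$1"
}

# Hypothetical helper: register the PEM file ($2) against a tunnel ID ($1).
create_tunnel_certificate() {
  curl "https://api.anthropic.com/v1/organizations/tunnels/$1/certificates" \
      -H 'Content-Type: application/json' \
      -H 'anthropic-version: 2026-10-21' \
      -H 'anthropic-beta: mcp-tunnels-2026-05-19' \
      -H "Authorization: Bearer $ANTHROPIC_API_KEY" \
      -d "$(cert_request_body "$2")"
}
```

Call it as `create_tunnel_certificate "$TUNNEL_ID" ca.pem`, where `ca.pem` is an example file name.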

### Response (200)

```json
{
  "id": "tcrt_01JmWq4ZxnBvR7tKpY2sLdH9",
  "archived_at": "2024-11-01T23:59:27.427722Z",
  "created_at": "2024-10-30T23:58:27.427722Z",
  "expires_at": "2024-10-30T23:58:27.427722Z",
  "fingerprint": "9f86d081884c7d659a2feaa0c55ad015a3bf4f1b2b0b822cd15d6c15b0f00a08",
  "tunnel_id": "tnl_01Hx9Kp2RtQvMn3sWbYdLcF8",
  "type": "tunnel_certificate"
}
```