---
title: Create Workspace
url: https://platform.claude.com/docs/en/api/beta/organization/workspaces/create
---

# Create Workspace

**POST** `/v1/organizations/workspaces`

Creates a Workspace in your organization.

## Headers

- `"anthropic-version": optional string`

  The version of the Claude API you want to use.

  Read more about [versioning and our version history](https://platform.claude.com/docs/en/api/versioning?sdk=http).

- `"anthropic-beta": optional array of AnthropicBeta`

  Optional header to specify the beta version(s) you want to use.

  - `string`

  - `"computer-use-2024-10-22"`

  - `"computer-use-2025-01-24"`

  - `"output-128k-2025-02-19"`

  - `"mcp-client-2025-04-04"`

  - `"mcp-client-2025-11-20"`

  - `"dev-full-thinking-2025-05-14"`

  - `"interleaved-thinking-2025-05-14"`

  - `"code-execution-2025-05-22"`

  - `"context-1m-2025-08-07"`

  - `"context-management-2025-06-27"`

  - `"model-context-window-exceeded-2025-08-26"`

  - `"fast-mode-2026-02-01"`

  - `"output-300k-2026-03-24"`

  - `"user-profiles-2026-03-24"`

  - `"user-profiles-2026-08-18"`

  - `"user-profiles-2026-09-04"`

  - `"advisor-tool-2026-03-01"`

  - `"managed-agents-2026-04-01"`

  - `"dreaming-2026-04-21"`

  - `"thinking-token-count-2026-05-13"`

  - `"server-side-fallback-2026-06-01"`

  - `"server-side-fallback-2026-07-01"`

  - `"fallback-credit-2026-06-01"`

  - `"fallback-credit-2026-07-01"`

  - `"agent-memory-2026-07-22"`

  - `"mid-conversation-tool-changes-2026-07-01"`

  - `"compact-2026-01-12"`

  - `"computer-use-2025-11-24"`

  - `"mcp-tunnels-2026-06-22"`

  - `"structured-outputs-2025-11-13"`

  - `"task-budgets-2026-03-13"`

  - `"thinking-display-updates-2026-08-18"`

  - `"mid-conversation-output-config-2026-07-01"`

  - `"thinking-binding-controls-2026-08-01"`

  - `"mid-conversation-system-clear-at-2026-08-21"`

  - `"compact-2026-09-04"`

  - `"inline-tools-2026-09-15"`

  - `"mcp-client-2026-09-15"`

  - `"ce-plugins-2026-09-01"`

  - `"spend-limit-reads-2026-09-26"`

  - `"telemetry-destinations-2026-08-11"`

  - `"webhooks-2026-10-07"`

  - `"admin-user-sign-out-2026-10-08"`

  - `"message-threads-2026-08-12"`

  - `"analytics-usage-cost-2026-08-24"`

  - `"experimental-claude-tag-2026-10-21"`

  - `"admin-ip-allowlist-2026-10-22"`

  - `"ce-claude-code-managed-settings-2026-10-06"`

  - `"ce-connectors-2026-09-16"`

  - `"ce-project-tags-2026-10-09"`

  - `"efs-2026-10-01"`

  - `"google-managed-data-controls-2026-09-01"`

  - `"mcp-client-2026-11-21"`

  - `"platform-efs-attestation-2026-11-05"`

  - `"resumption-2026-10-08"`

  - `"thinking-display-titles-2026-12-01"`

  - `"user-profiles-billing-2026-10-01"`
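
The header takes an array of beta names. The sketch below shows one way to build it from the shell, assuming multiple names are sent as a single comma-separated value. The `beta_header` helper is hypothetical, and the two betas are picked from the list only for illustration.

```bash
# Hypothetical helper: joins its arguments with commas into one header line.
# Assumption: the header accepts several betas as a comma-separated value.
beta_header() {
  # The subshell keeps the IFS change from leaking into the calling shell.
  (IFS=,; printf 'anthropic-beta: %s\n' "$*")
}

beta_header efs-2026-10-01 webhooks-2026-10-07
# anthropic-beta: efs-2026-10-01,webhooks-2026-10-07
```

The output can be passed to curl as `-H "$(beta_header efs-2026-10-01)"`.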

## Body parameters

- `name: string`

  Name of the Workspace.

  minLength: 1, maxLength: 255

- `data_residency: optional BetaDataResidencyCreateConfig or null`

  Data residency configuration for the Workspace. If omitted, defaults to `workspace_geo: "us"`, `allowed_inference_geos: "unrestricted"`, and `default_inference_geo: "global"`.

  - `allowed_inference_geos: optional array of BetaAllowedInferenceGeo or "unrestricted" or null`

    Permitted inference geo values: either a list of specific geos or the string `"unrestricted"`, which allows all geos. Defaults to `"unrestricted"` if omitted.

    - `Geos = array of BetaAllowedInferenceGeo`

      - `"global"`

      - `"us"`

    - `"unrestricted"`

  - `default_inference_geo: optional "global" or "us" or null`

    Default inference geo applied when requests omit the parameter. Defaults to `"global"` if omitted. Must be a member of `allowed_inference_geos` unless `allowed_inference_geos` is `"unrestricted"`.

    - `"global"`

    - `"us"`

  - `workspace_geo: optional "us" or null`

    Geographic region for Workspace data storage. Immutable after creation. Defaults to `"us"` if omitted.

- `display_color: optional string or null`

  Hex color code representing the Workspace in the Anthropic Console.

  maxLength: 7, pattern: ^#[0-9A-Fa-f]{6}$

- `external_key_id: optional string or null`

  ID of the customer-managed encryption key (CMEK) configuration to use for this
  Workspace. Setting this field requires CMEK to be enabled for your
  organization. When set, data stored for this Workspace is encrypted with the
  referenced key. Create key configurations with the External Keys API. On
  Claude Platform on AWS, the value for an AWS KMS key is the key's ARN, and your
  organization's own key must be a single-Region key in the same Region as the
  Workspace. If that key is outside the Workspace's AWS account, it can be attached
  only by updating an active Workspace. On that platform, the key is validated
  against this Workspace when it is attached, so a key-policy problem is reported
  as an error on this request. This field is write-once: once a key is attached to
  a Workspace, it cannot be detached or replaced. To rotate key material, rotate
  the underlying key on your cloud KMS; the `external_key_id` stays the same.

- `inference_data_privacy: optional BetaInferenceDataPrivacyCreateParam`

  Where the Workspace's retained inference data and transcript copies go, and whether Anthropic's human review applies. Requires `efs-2026-10-01` in the `anthropic-beta` header. The field can't be null.

  If you omit it, `human_review` defaults to `enabled`, and both `safeguards_storage` and `transcripts_storage` default to `internal`. With zero data retention, `safeguards_storage` defaults to `none` instead.

  To set this field, use an OAuth token or an API key that belongs to a user or a service account. An Admin API key can only set `safeguards_storage` to `none`, and only if the organization is on zero data retention and the change doesn't detach storage.

  - `human_review: optional BetaAnthropicHumanReviewParam`

    Whether Anthropic's human review applies to the Workspace. Setting `disabled` requires Anthropic's approval. Defaults to `enabled` if omitted. Cannot be null.

    - `type: "disabled" or "enabled"`

      - `"disabled"`

      - `"enabled"`

  - `safeguards_storage: optional BetaStorageMemberParam`

    Destination for the data that Anthropic's safeguards systems retain for the Workspace. Once the attachment takes effect, `external` sends it to the External Storage that `external_storage_id` names. `internal` means no External Storage: the data goes to Anthropic's storage or, on a cloud provider's platform, to that provider's storage.

    Organizations with zero data retention must use the Console to change to `internal`. For these organizations, `none` turns retention off and detaches this field's External Storage, while changing to `external` turns retention on. If an existing Workspace can't change to `external`, create a new one with that storage.

    Defaults to `internal` if omitted, or to `none` with zero data retention. Cannot be null.

    - `BetaInternalStorageParam object`

      No External Storage for this purpose.

      - `type: "internal"`

    - `BetaExternalStorageMemberParam object`

      The organization's External Storage that `external_storage_id` names.

      - `type: "external"`

      - `external_storage_id: string`

        The External Storage ID, which starts with `estrg_`. Through Claude Platform on AWS, storage whose `provider_config.type` is `aws` has its bucket ARN as its ID instead: `arn:<partition>:s3:::<bucket_name>`, where `<partition>` is the partition of the bucket's region.

    - `BetaNoStorageParam object`

      The organization's zero data retention applies. For `safeguards_storage` only.

      - `type: "none"`

  - `transcripts_storage: optional BetaStorageMemberParam`

    Where copies of the Workspace's transcripts and its cases (Anthropic's safety findings about those transcripts) go. Once the attachment takes effect, `external` sends them to the External Storage that `external_storage_id` names. `internal` means no External Storage, so no copies are made. Defaults to `internal` if omitted. Cannot be null.

- `tags: optional map[string] or null`

  User-defined tags as string key-value pairs. Keys may not begin with `anthropic`.

- `user_profile_id: optional string or null`

  ID of a user profile to attach to the Workspace. Every inference request through the Workspace must then name this user profile; the API rejects a request that names none or a different one. The user profile can't be replaced or removed later, and it can't be deleted until every Workspace that has it is archived.
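
The `name`, `display_color`, and `tags` constraints above can be checked locally before sending a request. This is a minimal sketch with hypothetical helper names; the API's own validation remains authoritative.

```bash
# Hypothetical pre-flight checks; each returns 0 when the value looks valid.

# name: minLength 1, maxLength 255.
valid_name() {
  [ "${#1}" -ge 1 ] && [ "${#1}" -le 255 ]
}

# display_color: maxLength 7 and the documented hex pattern.
valid_color() {
  [ "${#1}" -le 7 ] && printf '%s\n' "$1" | grep -Eq '^#[0-9A-Fa-f]{6}$'
}

# tags: keys may not begin with "anthropic".
valid_tag_key() {
  case "$1" in
    anthropic*) return 1 ;;
    *) return 0 ;;
  esac
}

valid_name "Workspace Name" && echo "name ok"          # name ok
valid_color "#6C5BB9" && echo "color ok"               # color ok
valid_tag_key "anthropic-team" || echo "key rejected"  # key rejected
```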
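
The membership rule between `default_inference_geo` and `allowed_inference_geos` can be sketched as follows. The `residency_ok` helper is hypothetical.

```bash
# Hypothetical check: residency_ok <default_inference_geo> [allowed geo ...]
residency_ok() {
  local default_geo="$1"
  local geo
  shift
  # An omitted allowed list defaults to "unrestricted", which allows any geo.
  if [ "$#" -eq 0 ]; then
    return 0
  fi
  for geo in "$@"; do
    if [ "$geo" = "unrestricted" ] || [ "$geo" = "$default_geo" ]; then
      return 0
    fi
  done
  return 1
}

residency_ok us us && echo "accepted"      # accepted
residency_ok global us || echo "rejected"  # rejected
```

A Workspace that allows only `"us"` should also set `default_inference_geo` to `"us"` explicitly.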
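
Two entries in the Errors section describe `inference_data_privacy` combinations that the API can refuse. The hypothetical `privacy_conflict` helper below sketches those two checks. It uses the defaults for an organization without zero data retention.

```bash
# Hypothetical check:
#   privacy_conflict <human_review> <safeguards_storage> <transcripts_storage>
# Prints the error code the combination could trigger, or "no-conflict".
privacy_conflict() {
  # Defaults for an organization without zero data retention.
  local review="${1:-enabled}"
  local safeguards="${2:-internal}"
  local transcripts="${3:-internal}"

  if [ "$review" = "enabled" ] && [ "$safeguards" = "external" ]; then
    echo "human_review_on_with_external_storage"
  elif [ "$review" = "disabled" ] && [ "$transcripts" != "external" ]; then
    echo "transcripts_storage_required"
  else
    echo "no-conflict"
  fi
}

privacy_conflict enabled external internal   # human_review_on_with_external_storage
privacy_conflict disabled internal internal  # transcripts_storage_required
privacy_conflict disabled external external  # no-conflict
```

A `no-conflict` result does not cover approvals, grants, or storage verification, which only the API can check.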

## Returns

- `BetaWorkspace object`

  - `type: "workspace"`

    Object type.

    For Workspaces, this is always `"workspace"`.

    default: workspace

  - `id: string`

    ID of the Workspace.

  - `archived_at: string or null`

    RFC 3339 datetime string indicating when the Workspace was archived, or `null` if the Workspace is not archived.

    format: date-time

  - `compartment_id: string`

    Identifier for this Workspace's encryption compartment. When you configure an
    AWS KMS customer-managed encryption key (CMEK) that isn't bound to a user
    profile, reference this value in your KMS key-policy condition so the key is
    scoped to this compartment. On GCP and Azure, Anthropic enforces the compartment
    binding automatically; you do not need to reference this value in your key
    configuration. See the CMEK integration guide for the required key
    configuration; unless your organization is on Claude Platform on AWS, it
    includes a separate value used during key validation. On Claude Platform on AWS,
    there is no separate validation value: your organization's own key is validated
    against this Workspace's own value when it is attached, so if its key policy
    uses the compartment condition, add this value to it before attaching the key.

  - `created_at: string`

    RFC 3339 datetime string indicating when the Workspace was created.

    format: date-time

  - `data_residency: BetaDataResidency`

    Data residency configuration.

    - `allowed_inference_geos: array of BetaAllowedInferenceGeo or "unrestricted"`

      Permitted inference geo values. `"unrestricted"` means all geos are allowed.

      - `Geos = array of BetaAllowedInferenceGeo`

        - `"global"`

        - `"us"`

      - `"unrestricted"`

    - `default_inference_geo: "global" or "us"`

      Default inference geo applied when requests omit the parameter.

      - `"global"`

      - `"us"`

    - `workspace_geo: "us"`

      Geographic region for Workspace data storage. Immutable after creation.

  - `display_color: string`

    Hex color code representing the Workspace in the Anthropic Console.

  - `external_key_id: string or null`

    ID of the customer-managed encryption key (CMEK) configuration to use for this
    Workspace. Setting this field requires CMEK to be enabled for your
    organization. When set, data stored for this Workspace is encrypted with the
    referenced key. Create key configurations with the External Keys API. On
    Claude Platform on AWS, the value for an AWS KMS key is the key's ARN, and your
    organization's own key must be a single-Region key in the same Region as the
    Workspace. If that key is outside the Workspace's AWS account, it can be attached
    only by updating an active Workspace. On that platform, the key is validated
    against this Workspace when it is attached, so a key-policy problem is reported
    as an error on this request. This field is write-once: once a key is attached to
    a Workspace, it cannot be detached or replaced. To rotate key material, rotate
    the underlying key on your cloud KMS; the `external_key_id` stays the same.

  - `name: string`

    Name of the Workspace.

  - `tags: map[string]`

    User-defined tags as string key-value pairs. Keys may not begin with `anthropic`.

  - `user_profile_id: string or null`

    ID of the user profile attached to the Workspace, or `null` if it has none. Every inference request through a Workspace that has a user profile must name that profile.

  - `inference_data_privacy: optional BetaInferenceDataPrivacy`

    Where the Workspace's retained inference data and transcript copies go, and whether Anthropic's human review applies. The API returns this object only if you send `efs-2026-10-01` in the `anthropic-beta` header. The object includes `safeguards_storage` even if your organization doesn't have External Storage enabled. Each of the object's other fields appears only if the corresponding feature is enabled.

    - `human_review: optional BetaAnthropicHumanReview`

      The Workspace's human review setting. Human review is off only while this is `disabled` and Anthropic's approval stands.

      - `type: "disabled" or "enabled"`

        - `"disabled"`

        - `"enabled"`

    - `safeguards_storage: optional BetaStorageMember`

      Destination for the data that Anthropic's safeguards systems retain for the Workspace. `external` sends it to the External Storage that `external_storage_id` names. `internal` means no External Storage: the data goes to Anthropic's storage or, on a cloud provider's platform, to that provider's storage. `none` means that the organization's zero data retention applies, even if External Storage is still attached. A recent change may not have taken effect yet.

      - `BetaInternalStorage object`

        No External Storage for this purpose.

        - `type: "internal"`

          default: internal

      - `BetaExternalStorageMember object`

        The organization's External Storage that `external_storage_id` names.

        - `type: "external"`

          default: external

        - `external_storage_id: string`

          The External Storage ID, which starts with `estrg_`. Through Claude Platform on AWS, storage whose `provider_config.type` is `aws` has its bucket ARN as its ID instead: `arn:<partition>:s3:::<bucket_name>`, where `<partition>` is the partition of the bucket's region.

      - `BetaNoStorage object`

        The organization's zero data retention applies. For `safeguards_storage` only.

        - `type: "none"`

          default: none

    - `transcripts_storage: optional BetaStorageMember`

      Where copies of the Workspace's transcripts and its cases (Anthropic's safety findings about those transcripts) go. `external` sends them to the External Storage that `external_storage_id` names. `internal` means no External Storage, so no copies are made. A recent change may not have taken effect yet.
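
A script often needs `id` for follow-up calls and `compartment_id` for an AWS KMS key-policy condition. The sketch below pulls both from an abbreviated response. The `string_field` helper is hypothetical and is plain text matching rather than JSON parsing: it assumes the value contains no escaped quotes and that no earlier nested key (such as a tag) has the same name.

```bash
# Hypothetical helper: string_field <json> <key>
# Prints the first string value found for <key>; prints nothing for null.
# Assumption: no escaped quotes in the value, no earlier key with that name.
string_field() {
  printf '%s\n' "$1" | grep -o "\"$2\": *\"[^\"]*\"" | head -n 1 | cut -d '"' -f 4
}

# Abbreviated response; the two IDs come from this page's example response.
response='{
  "id": "wrkspc_01AbCdEfGhJkLmNpQrStUvWx",
  "compartment_id": "f8a7b6c5-4d3e-4f1a-8b9c-0d1e2f3a4b5c",
  "external_key_id": null
}'

string_field "$response" id              # wrkspc_01AbCdEfGhJkLmNpQrStUvWx
string_field "$response" compartment_id  # f8a7b6c5-4d3e-4f1a-8b9c-0d1e2f3a4b5c
```

A real JSON parser such as `jq` avoids both assumptions and is the safer choice where it is available.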

## Errors

Any method can also return the general [HTTP errors](https://platform.claude.com/docs/en/api/errors?sdk=http).

Each code below is the value of `error.details.error_code` in the response body.

- `access_transparency_required` (HTTP status 400)

  The request needs Access Transparency, which is off, and the request itself can't turn it on. The error's `message` says what to do next.

- `approval_required` (HTTP status 400)

  Turning human review off needs Anthropic's approval for the organization, and the organization doesn't have it. Contact Anthropic support to request approval.

- `baa_confirmation_required` (HTTP status 400)

  The organization has a Business Associate Agreement (BAA), which does not cover Enterprise Frontier Safeguards, so the request changed nothing. Make the change in the Claude Console and confirm that no protected health information (PHI) will be sent to the Workspace.

- `external_key_validation_failed` (HTTP status 400)

  The External Key failed Anthropic's validation, so the request was refused. The error's `message` gives the reason, if there is one.

- `external_key_validation_timed_out` (HTTP status 400)

  Anthropic's validation of the External Key did not finish in time, so the request was refused. Wait a moment, then send the request again.

- `external_storage_not_available` (HTTP status 400)

  External Storage isn't available for this Workspace, so only `internal` storage is accepted. The error's `message` says why.

- `grant_required` (HTTP status 400)

  Anthropic has not approved External Storage for the organization, for the Workspace, or (for storage bound to a user profile) for that user profile. Contact your Anthropic account team.

- `human_review_not_available` (HTTP status 400)

  Human review can't be set as requested on this Workspace, so the request changed nothing. The error's `message` says what to do instead.

- `human_review_on_with_external_storage` (HTTP status 400)

  The request would leave the Workspace with `inference_data_privacy.safeguards_storage` set to External Storage and `inference_data_privacy.human_review` enabled. Anthropic doesn't offer human review of data in a customer's own storage. Set `human_review` to `disabled`, or `safeguards_storage` to `internal`.

- `invalid_storage_arn` (HTTP status 400)

  On Claude Platform on AWS, the External Storage ID in the request is neither a bucket ARN nor an `estrg_` ID, or is the `estrg_` ID of AWS storage. Name AWS storage by its bucket ARN, `arn:<partition>:s3:::<bucket_name>`, which responses return as its `id`.

- `key_profile_mismatch` (HTTP status 400)

  After this request, the External Key and the Workspace would not have the same user profile. A key and its Workspace must have the same user profile, or both have none.

- `organization_not_eligible` (HTTP status 400)

  The feature isn't offered to this organization. The error's `message` names the kind of organization or, when it names none, says to contact your Anthropic account team.

- `storage_capacity_reached` (HTTP status 400)

  Anthropic has no room for this External Storage at the moment. Contact your Anthropic account team.

- `storage_not_attachable` (HTTP status 400)

  This External Storage can't be attached to the setting named in `field`. The error's `message` says why.

- `storage_profile_mismatch` (HTTP status 400)

  The Workspace's storage and its user profile don't match: the Workspace and its storage must have the same user profile, or both have none.

- `storage_verification_failed` (HTTP status 400)

  The External Storage failed verification, so the request changed nothing. `failed_checks` lists what to fix.

- `transcripts_storage_required` (HTTP status 400)

  The request would leave the Workspace with `inference_data_privacy.human_review` disabled and `inference_data_privacy.transcripts_storage` not set to External Storage. With human review disabled, the organization reviews its own flagged requests, and for this Workspace it can receive them only in that storage.

- `user_profile_not_found` (HTTP status 400)

  The request depends on a user profile that does not exist in the organization or is no longer active. The request either names this user profile by ID, or names a resource, such as an External Key, that is bound to it.

- `workspace_policy_violation` (HTTP status 400)

  The request breaks the organization's Workspace Policy. The error's `message` says which rule it broke; an organization admin can see and change the policy in the Console.

- `sandbox_egress_restricted` (HTTP status 403)

  The request came from a Claude sandbox with restricted network access, which is not allowed to make this request. Send it from outside the sandbox, or from a sandbox with unrestricted network access.

- `external_key_changed` (HTTP status 409)

  The External Key changed while the request was validating it. Send the request again.

- `authorization_check_unavailable` (HTTP status 503)

  One of the organization's approvals from Anthropic could not be read, so nothing was done. Retry the request, waiting for the `Retry-After` delay first if the response gives one.

- `workspace_created_incomplete` (HTTP status 503)

  The Workspace was created, but some of what the request asked for did not take effect, or may not have. Don't resend the create request. The error's `message` says what to do with the Workspace at `workspace_id`.
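
The two 503 codes call for opposite handling, so retrying on HTTP status alone could create a duplicate Workspace. A minimal sketch of branching on `error.details.error_code` instead follows. The `next_step` helper and its action labels are hypothetical, and treating every other code as not worth an unchanged retry is an assumption.

```bash
# Hypothetical helper: maps error.details.error_code to a suggested action.
next_step() {
  case "$1" in
    workspace_created_incomplete)
      # The Workspace already exists, so the create must not be sent again.
      echo "do-not-resend" ;;
    external_key_changed)
      echo "retry" ;;
    external_key_validation_timed_out|authorization_check_unavailable)
      # Wait first, honoring Retry-After when the response includes it.
      echo "wait-then-retry" ;;
    *)
      # Assumption: other codes need a change before another attempt.
      echo "read-message" ;;
  esac
}

next_step authorization_check_unavailable  # wait-then-retry
next_step workspace_created_incomplete     # do-not-resend
```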

## Example

```bash
curl https://api.anthropic.com/v1/organizations/workspaces \
    -H 'Content-Type: application/json' \
    -H 'anthropic-version: 2026-10-21' \
    -H "Authorization: Bearer $ANTHROPIC_API_KEY" \
    -d '{
          "name": "Workspace Name",
          "display_color": "#6C5BB9",
          "external_key_id": "ekey_01SDCCSbTxrXDpWc1phhtcfK",
          "tags": {
            "env": "prod",
            "team": "platform"
          },
          "user_profile_id": "uprof_01SDCCSbTxrXDpWc1phhtcfK"
        }'
```

### Response (200)

```json
{
  "id": "wrkspc_01AbCdEfGhJkLmNpQrStUvWx",
  "archived_at": "2024-11-01T23:59:27.427722Z",
  "compartment_id": "f8a7b6c5-4d3e-4f1a-8b9c-0d1e2f3a4b5c",
  "created_at": "2024-10-30T23:58:27.427722Z",
  "data_residency": {
    "allowed_inference_geos": "unrestricted",
    "default_inference_geo": "global",
    "workspace_geo": "us"
  },
  "display_color": "#6C5BB9",
  "external_key_id": "ekey_01SDCCSbTxrXDpWc1phhtcfK",
  "name": "Workspace Name",
  "tags": {
    "env": "prod",
    "team": "platform"
  },
  "type": "workspace",
  "user_profile_id": "uprof_01SDCCSbTxrXDpWc1phhtcfK",
  "inference_data_privacy": {
    "human_review": {
      "type": "disabled"
    },
    "safeguards_storage": {
      "type": "internal"
    },
    "transcripts_storage": {
      "type": "internal"
    }
  }
}
```
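
The request above leaves `data_residency` at its defaults. As a sketch, a Workspace restricted to US inference could be requested as follows. The function name and the Workspace name are hypothetical; the endpoint and headers follow this page's example.

```bash
# Hypothetical wrapper: creates a Workspace limited to the "us" inference geo.
# default_inference_geo is set because it must be in allowed_inference_geos.
# "US-only Workspace" is a placeholder name.
create_us_workspace() {
  curl https://api.anthropic.com/v1/organizations/workspaces \
      -H 'Content-Type: application/json' \
      -H 'anthropic-version: 2026-10-21' \
      -H "Authorization: Bearer $ANTHROPIC_API_KEY" \
      -d '{
            "name": "US-only Workspace",
            "data_residency": {
              "workspace_geo": "us",
              "allowed_inference_geos": ["us"],
              "default_inference_geo": "us"
            }
          }'
}
```

Set `ANTHROPIC_API_KEY`, then run `create_us_workspace` to send the request.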

## Example (Claude Platform on AWS)

```bash
curl "https://aws-external-anthropic.${AWS_REGION}.api.aws/v1/organizations/workspaces" \
    -H 'Content-Type: application/json' \
    -H 'anthropic-version: 2026-10-21' \
    --aws-sigv4 "aws:amz:$AWS_REGION:aws-external-anthropic" \
    --user "$AWS_ACCESS_KEY_ID:$AWS_SECRET_ACCESS_KEY" \
    -H "x-amz-security-token: $AWS_SESSION_TOKEN" \
    -H "anthropic-workspace-id: $ANTHROPIC_AWS_WORKSPACE_ID" \
    -d '{
          "name": "Workspace Name",
          "display_color": "#6C5BB9",
          "external_key_id": "ekey_01SDCCSbTxrXDpWc1phhtcfK",
          "tags": {
            "env": "prod",
            "team": "platform"
          },
          "user_profile_id": "uprof_01SDCCSbTxrXDpWc1phhtcfK"
        }'
```
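
On this platform, AWS storage is named by its bucket ARN rather than an `estrg_` ID. The sketch below builds that ARN and a request body that sends transcript copies to it. The helper names and `example-bucket` are hypothetical, and it assumes the bucket is in the `aws` partition and is already set up as External Storage.

```bash
# Hypothetical helper: bucket_arn <partition> <bucket_name>
bucket_arn() {
  printf 'arn:%s:s3:::%s\n' "$1" "$2"
}

# Hypothetical helper: prints a create body that uses the given storage ID
# for transcripts and leaves the other privacy settings at their defaults.
transcripts_body() {
  cat <<EOF
{
  "name": "Workspace Name",
  "inference_data_privacy": {
    "transcripts_storage": {
      "type": "external",
      "external_storage_id": "$1"
    }
  }
}
EOF
}

# Assumption: placeholder bucket in the "aws" partition.
arn=$(bucket_arn aws example-bucket)
echo "$arn"  # arn:aws:s3:::example-bucket
body=$(transcripts_body "$arn")
```

The body could replace the `-d` value above as `-d "$body"`, together with `-H 'anthropic-beta: efs-2026-10-01'`, which `inference_data_privacy` requires.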

## Example (Google Cloud, Anthropic managed)

```bash
curl "https://claude.googleapis.com/v1/projects/${ANTHROPIC_GOOGLE_CLOUD_PROJECT}/locations/global/claudeOrganization/invoke/v1/organizations/workspaces" \
    -H 'Content-Type: application/json' \
    -H 'anthropic-version: 2026-10-21' \
    -H "Authorization: Bearer $(gcloud auth application-default print-access-token)" \
    -d '{
          "name": "Workspace Name",
          "display_color": "#6C5BB9",
          "external_key_id": "ekey_01SDCCSbTxrXDpWc1phhtcfK",
          "tags": {
            "env": "prod",
            "team": "platform"
          },
          "user_profile_id": "uprof_01SDCCSbTxrXDpWc1phhtcfK"
        }'
```