---
title: Create Workspace Member
url: https://platform.claude.com/docs/en/api/beta/organization/workspaces/members/add
---

# Create Workspace Member

**POST** `/v1/organizations/workspaces/{workspace_id}/members`

Adds a User to a Workspace with the specified role and returns the resulting Workspace Member.

## Path parameters

- `workspace_id: string`

  ID of the Workspace.

## Headers

- `"anthropic-version": optional string`

  The version of the Claude API you want to use.

  Read more about [versioning and our version history](https://platform.claude.com/docs/en/api/versioning?sdk=http).

## Body parameters

- `user_id: string`

  ID of the User.

- `workspace_role: BetaNoBillingWorkspaceRole`

  Role of the new Workspace Member. Cannot be `workspace_billing`.

  - `"workspace_admin"`

  - `"workspace_developer"`

  - `"workspace_restricted_developer"`

  - `"workspace_user"`
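
A client can reject a disallowed role before sending the request. The following is a minimal sketch of that check. `build_member_body` is a hypothetical helper name, not part of the API, and the sketch assumes user IDs contain no characters that need JSON escaping.

```bash
# Hypothetical helper: prints the JSON request body, or fails on a disallowed role.
build_member_body() {
  case "$2" in
    # The four accepted roles; workspace_billing is deliberately absent.
    workspace_admin|workspace_developer|workspace_restricted_developer|workspace_user) ;;
    *) echo "invalid workspace_role: $2" >&2; return 1 ;;
  esac
  # Assumption: the user ID needs no JSON escaping.
  printf '{"user_id": "%s", "workspace_role": "%s"}\n' "$1" "$2"
}

build_member_body user_01WxYzAbCdEfGhJkMnPqRsTu workspace_developer
# → {"user_id": "user_01WxYzAbCdEfGhJkMnPqRsTu", "workspace_role": "workspace_developer"}
```

Matching against an allowlist, rather than excluding only `workspace_billing`, also catches misspelled role names.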

## Returns

- `BetaWorkspaceMember object`

  - `type: "workspace_member"`

    Object type.

    For Workspace Members, this is always `"workspace_member"`.

    Default: `"workspace_member"`

  - `user_id: string`

    ID of the User.

  - `workspace_id: string`

    ID of the Workspace.

  - `workspace_role: BetaWorkspaceRole`

    Role of the Workspace Member.

    - `"workspace_admin"`

    - `"workspace_billing"`

    - `"workspace_developer"`

    - `"workspace_restricted_developer"`

    - `"workspace_user"`
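
One way to use the returned object is to confirm that the member received the requested role. This is a minimal sketch: `json_field` and `check_member` are hypothetical helper names, and the `sed` extraction assumes a flat object whose values are strings without escaped quotes.

```bash
# Hypothetical helper: prints the string value of key $2 in JSON text $1.
# Assumption: flat object, string values without escaped quotes.
json_field() {
  printf '%s\n' "$1" | sed -n "s/.*\"$2\"[[:space:]]*:[[:space:]]*\"\([^\"]*\)\".*/\1/p"
}

# Hypothetical helper: succeeds if $1 is a workspace_member whose role is $2.
check_member() {
  [ "$(json_field "$1" type)" = "workspace_member" ] &&
    [ "$(json_field "$1" workspace_role)" = "$2" ]
}

response='{
  "type": "workspace_member",
  "user_id": "user_01WxYzAbCdEfGhJkMnPqRsTu",
  "workspace_id": "wrkspc_01AbCdEfGhJkLmNpQrStUvWx",
  "workspace_role": "workspace_admin"
}'

if check_member "$response" workspace_admin; then
  echo "role confirmed"
fi
```

A real JSON parser is the safer choice in production code; `sed` only keeps the sketch free of extra dependencies.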

## Errors

In addition to the errors listed here, any method can return the general [HTTP errors](https://platform.claude.com/docs/en/api/errors?sdk=http).

Each code below is the value of `error.details.error_code` in the response body.

- `workspace_member_limit_exceeded` (HTTP status 400)

  The workspace has reached the member limit that Anthropic set for it.

- `sandbox_egress_restricted` (HTTP status 403)

  The request came from a Claude sandbox with restricted network access, and such sandboxes are not allowed to make this request. Send it from outside the sandbox, or from a sandbox with unrestricted network access.
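
These errors can be told apart by pairing the HTTP status with `error.details.error_code`. The following is a minimal sketch under two assumptions: `describe_error` is a hypothetical helper name, and the sample body is an illustrative fragment showing only the documented `error.details.error_code` path, not a complete error response.

```bash
# Hypothetical helper: maps HTTP status $1 and response body $2 to a short hint.
describe_error() {
  # Assumption: "error_code" appears at most once in the body.
  code=$(printf '%s\n' "$2" |
    sed -n 's/.*"error_code"[[:space:]]*:[[:space:]]*"\([^"]*\)".*/\1/p')
  case "$1:$code" in
    400:workspace_member_limit_exceeded)
      echo "workspace member limit reached" ;;
    403:sandbox_egress_restricted)
      echo "send from outside the restricted sandbox" ;;
    *)
      # Anything else is left to the general HTTP errors.
      echo "HTTP $1: see general HTTP errors" ;;
  esac
}

# Illustrative fragment; a real error body may contain additional fields.
body='{"error": {"details": {"error_code": "workspace_member_limit_exceeded"}}}'
describe_error 400 "$body"
# → workspace member limit reached
```

With `curl`, the status code can be captured alongside the body by adding `-w '%{http_code}'` and writing the body to a file with `-o`.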

## Example

```bash
curl https://api.anthropic.com/v1/organizations/workspaces/$WORKSPACE_ID/members \
    -H 'Content-Type: application/json' \
    -H 'anthropic-version: 2026-10-21' \
    -H "Authorization: Bearer $ANTHROPIC_API_KEY" \
    -d '{
          "user_id": "user_01WxYzAbCdEfGhJkMnPqRsTu",
          "workspace_role": "workspace_admin"
        }'
```

### Response (200)

```json
{
  "type": "workspace_member",
  "user_id": "user_01WxYzAbCdEfGhJkMnPqRsTu",
  "workspace_id": "wrkspc_01AbCdEfGhJkLmNpQrStUvWx",
  "workspace_role": "workspace_admin"
}
```