---
title: Credentials
url: https://platform.claude.com/docs/en/api/beta/vaults/credentials
---

# Credentials

## Create a Credential

**POST** `/v1/vaults/{vault_id}/credentials`

Creates a credential in the specified vault. Sensitive fields sent in the request are never returned in responses.

### Path parameters

- `vault_id: string`

  Identifier of the vault to create the credential in.

### Headers

- `"anthropic-version": optional string`

  The version of the Claude API you want to use.

  For details, see [versioning and version history](https://platform.claude.com/docs/en/api/versioning?sdk=http).

- `"anthropic-beta": optional array of AnthropicBeta`

  This endpoint is in beta: requests must send `managed-agents-2026-04-01` in this header.

  - `string`

  - `"computer-use-2024-10-22"`

  - `"computer-use-2025-01-24"`

  - `"output-128k-2025-02-19"`

  - `"mcp-client-2025-04-04"`

  - `"mcp-client-2025-11-20"`

  - `"dev-full-thinking-2025-05-14"`

  - `"interleaved-thinking-2025-05-14"`

  - `"code-execution-2025-05-22"`

  - `"context-1m-2025-08-07"`

  - `"context-management-2025-06-27"`

  - `"model-context-window-exceeded-2025-08-26"`

  - `"fast-mode-2026-02-01"`

  - `"output-300k-2026-03-24"`

  - `"user-profiles-2026-03-24"`

  - `"user-profiles-2026-08-18"`

  - `"user-profiles-2026-09-04"`

  - `"advisor-tool-2026-03-01"`

  - `"managed-agents-2026-04-01"`

  - `"dreaming-2026-04-21"`

  - `"thinking-token-count-2026-05-13"`

  - `"server-side-fallback-2026-06-01"`

  - `"server-side-fallback-2026-07-01"`

  - `"fallback-credit-2026-06-01"`

  - `"fallback-credit-2026-07-01"`

  - `"agent-memory-2026-07-22"`

  - `"mid-conversation-tool-changes-2026-07-01"`

  - `"compact-2026-01-12"`

  - `"computer-use-2025-11-24"`

  - `"mcp-tunnels-2026-06-22"`

  - `"structured-outputs-2025-11-13"`

  - `"task-budgets-2026-03-13"`

  - `"thinking-display-updates-2026-08-18"`

  - `"mid-conversation-output-config-2026-07-01"`

  - `"thinking-binding-controls-2026-08-01"`

  - `"mid-conversation-system-clear-at-2026-08-21"`

  - `"compact-2026-09-04"`

  - `"inline-tools-2026-09-15"`

  - `"mcp-client-2026-09-15"`

  - `"ce-plugins-2026-09-01"`

  - `"spend-limit-reads-2026-09-26"`

  - `"telemetry-destinations-2026-08-11"`

  - `"webhooks-2026-10-07"`

  - `"admin-user-sign-out-2026-10-08"`

  - `"message-threads-2026-08-12"`

  - `"analytics-usage-cost-2026-08-24"`

  - `"experimental-claude-tag-2026-10-21"`

  - `"admin-ip-allowlist-2026-10-22"`

  - `"ce-claude-code-managed-settings-2026-10-06"`

  - `"ce-connectors-2026-09-16"`

  - `"ce-project-tags-2026-10-09"`

  - `"efs-2026-10-01"`

  - `"google-managed-data-controls-2026-09-01"`

  - `"mcp-client-2026-11-21"`

  - `"platform-efs-attestation-2026-11-05"`

  - `"resumption-2026-10-08"`

  - `"thinking-display-titles-2026-12-01"`

  - `"user-profiles-billing-2026-10-01"`

- `"anthropic-workspace-id": optional string`

  Optional header to select the Workspace for this request. The value is a Workspace ID (for example, `wrkspc_011CZkZaBF1tNoB5wlCeusgy`).

  Needed only when the credential that authenticates this request can act on more than one Workspace. If that credential belongs to a specific Workspace, you can omit the header; if you send it, it must match that Workspace.
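
The header rules above can be collected into one wrapper: the beta header goes on every request, and the Workspace header goes on only when an ID is available. This is a minimal sketch. The function name `vault_api` and the variable `ANTHROPIC_WORKSPACE_ID` are hypothetical, and the version and authorization values are copied from this page's curl examples.

```bash
# Hypothetical helper: call the API with the headers described above.
# Usage: vault_api API_PATH [extra curl arguments...]
vault_api() {
  api_path="$1"
  shift

  # The Workspace header is optional, so append it only when an ID is set.
  # ANTHROPIC_WORKSPACE_ID is an assumed variable name.
  if [ -n "${ANTHROPIC_WORKSPACE_ID:-}" ]; then
    set -- "$@" -H "anthropic-workspace-id: $ANTHROPIC_WORKSPACE_ID"
  fi

  # The beta header is required while this endpoint is in beta.
  curl "https://api.anthropic.com$api_path" \
      -H 'anthropic-version: 2026-10-21' \
      -H 'anthropic-beta: managed-agents-2026-04-01' \
      -H "Authorization: Bearer $ANTHROPIC_API_KEY" \
      "$@"
}
```

For example, `vault_api "/v1/vaults/$VAULT_ID/credentials"` sends a GET request, and any extra arguments pass straight through to curl.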

### Body parameters

- `auth: BetaManagedAgentsMCPOAuthCreateParams or BetaManagedAgentsStaticBearerCreateParams or BetaManagedAgentsEnvironmentVariableCreateParams`

  Authentication configuration for the credential.

  - `BetaManagedAgentsMCPOAuthCreateParams object`

    Parameters for creating an MCP OAuth credential.

    - `type: "mcp_oauth"`

    - `access_token: string`

      The OAuth access token to send to the MCP server.

      minLength: 1, maxLength: 8192, pattern: ^[^\x00-\x1f\x7f]*$

    - `mcp_server_url: string`

      URL of the MCP server this credential authenticates against.

      minLength: 1, maxLength: 2047

    - `expires_at: optional string or null`

      When `access_token` expires, in RFC 3339 format. Must be in the future.

      format: date-time

    - `refresh: optional BetaManagedAgentsMCPOAuthRefreshParams or null`

      Refresh token configuration, if the credential supports token refresh.

      - `client_id: string`

        The OAuth client ID to use when refreshing the access token. It can't be changed after the credential is created.

        minLength: 1, maxLength: 1024

      - `refresh_token: string`

        The OAuth refresh token that the API uses to get a new access token when the current one expires.

        minLength: 1, maxLength: 8192

      - `token_endpoint: string`

        Token endpoint URL used to refresh the access token.

        minLength: 1, maxLength: 2047

      - `token_endpoint_auth: BetaManagedAgentsTokenEndpointAuthNoneParam or BetaManagedAgentsTokenEndpointAuthBasicParam or BetaManagedAgentsTokenEndpointAuthPostParam`

        - `BetaManagedAgentsTokenEndpointAuthNoneParam object`

          Token endpoint requires no client authentication.

          - `type: "none"`

        - `BetaManagedAgentsTokenEndpointAuthBasicParam object`

          Token endpoint uses HTTP Basic authentication with client credentials.

          - `type: "client_secret_basic"`

          - `client_secret: string`

            The OAuth client secret, sent to `token_endpoint` with HTTP Basic authentication.

            minLength: 1, maxLength: 512

        - `BetaManagedAgentsTokenEndpointAuthPostParam object`

          Token endpoint uses POST body authentication with client credentials.

          - `type: "client_secret_post"`

          - `client_secret: string`

            The OAuth client secret, sent to `token_endpoint` in the POST body.

            minLength: 1, maxLength: 512

      - `resource: optional string or null`

        OAuth resource indicator.

        minLength: 1, maxLength: 2047

      - `scope: optional string or null`

        OAuth scope for the refresh request.

        minLength: 1, maxLength: 8192

  - `BetaManagedAgentsStaticBearerCreateParams object`

    Parameters for creating a static bearer token credential.

    - `type: "static_bearer"`

    - `token: string`

      The static bearer token to send to the MCP server, such as an API key or personal access token.

      minLength: 1, maxLength: 8192, pattern: ^[^\x00-\x1f\x7f]*$

    - `mcp_server_url: string`

      URL of the MCP server this credential authenticates against.

      minLength: 1, maxLength: 2047

  - `BetaManagedAgentsEnvironmentVariableCreateParams object`

    Parameters for creating an environment variable credential.

    - `type: "environment_variable"`

    - `networking: BetaManagedAgentsCredentialNetworkingParams`

      Controls which outbound hosts can receive the substituted secret value.

      - `BetaManagedAgentsUnrestrictedCredentialNetworkingParams object`

        Substitute the secret into requests to any host that the session's Environment network policy permits egress to. That policy is the only boundary on where the secret can be sent.

        - `type: "unrestricted"`

      - `BetaManagedAgentsLimitedCredentialNetworkingParams object`

        Substitute the secret only on requests to the listed hosts.

        - `type: "limited"`

        - `allowed_hosts: array of string`

          The hosts that can receive the credential's secret. The secret is substituted only into outbound requests to these hosts.

          Each entry is a bare hostname (`api.example.com`), an IPv4 address (`192.0.2.1`), or a `*.` wildcard (`*.example.com`). URLs, ports, paths, and IPv6 addresses aren't accepted. The list can have up to 16 entries.

    - `secret_name: string`

      Name of the environment variable. It can't be changed after the credential is created.

      minLength: 1, maxLength: 255, pattern: ^[A-Z_][A-Z0-9_]*$

    - `secret_value: string`

      The secret to substitute into the agent's outbound requests. It's write-only and never returned in responses.

      minLength: 1, maxLength: 4096, pattern: ^[^\x00-\x1f\x7f]*$

    - `injection_location: optional BetaManagedAgentsInjectionLocationParams`

      Where in the outbound request the secret value may be substituted.

      - `body: optional boolean`

        Substitute when the placeholder appears in the request body.

      - `header: optional boolean`

        Substitute when the placeholder appears in a request header value.

- `display_name: optional string or null`

  Human-readable name for the credential. Up to 255 characters.

  maxLength: 255

- `metadata: optional map[string]`

  Arbitrary key-value metadata to attach to the credential. Up to 16 pairs, with keys up to 64 characters and values up to 512 characters.
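
The `environment_variable` variant has several constraints, so it can help to check some of them before sending a request. The sketch below builds a request body with `limited` networking and rejects inputs that break the documented rules for `secret_name`, `secret_value`, and `allowed_hosts`. The functions `json_escape` and `env_var_body` are hypothetical, header-only injection is an illustrative choice, and the API may apply further validation.

```bash
# Hypothetical helper: escape backslashes and double quotes for a JSON string.
json_escape() {
  printf '%s' "$1" | sed -e 's/\\/\\\\/g' -e 's/"/\\"/g'
}

# Hypothetical helper: print an environment_variable request body.
# Usage: env_var_body SECRET_NAME SECRET_VALUE [HOST...]
# The body runs in a subshell so the locale change does not leak out.
env_var_body() (
  export LC_ALL=C  # make the character ranges below ASCII-only
  name="$1"
  value="$2"
  shift 2

  # secret_name must match ^[A-Z_][A-Z0-9_]*$ and be at most 255 characters.
  case "$name" in
    '' | [!A-Z_]* | *[!A-Z0-9_]*) echo "invalid secret_name" >&2; return 1 ;;
  esac
  if [ "${#name}" -gt 255 ]; then
    echo "secret_name is too long" >&2
    return 1
  fi

  # secret_value must be non-empty and free of control characters.
  case "$value" in
    '' | *[[:cntrl:]]*) echo "invalid secret_value" >&2; return 1 ;;
  esac

  # allowed_hosts can have up to 16 entries.
  if [ "$#" -gt 16 ]; then
    echo "too many allowed_hosts entries" >&2
    return 1
  fi

  hosts=''
  for host in "$@"; do
    # A slash or colon indicates a URL, path, port, or IPv6 address.
    case "$host" in
      '' | */* | *:*) echo "invalid host: $host" >&2; return 1 ;;
    esac
    hosts="${hosts:+$hosts,}\"$(json_escape "$host")\""
  done

  # Assumption: this example substitutes the secret in headers only.
  printf '{"auth":{"type":"environment_variable","secret_name":"%s","secret_value":"%s","networking":{"type":"limited","allowed_hosts":[%s]},"injection_location":{"header":true,"body":false}}}\n' \
      "$name" "$(json_escape "$value")" "$hosts"
)

env_var_body EXAMPLE_API_KEY 'example-secret' api.example.com '*.example.com'
```

Because control characters are rejected in the secret value, escaping backslashes and double quotes is enough to make it a valid JSON string.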

### Returns

- `BetaManagedAgentsCredential object`

  A credential stored in a vault. Sensitive fields are never returned in responses.

  - `type: "vault_credential"`

  - `id: string`

    The unique ID of the credential (`vcrd_...`).

  - `archived_at: string or null`

    When the credential was archived. Null if not archived.

    format: date-time

  - `auth: BetaManagedAgentsMCPOAuthAuthResponse or BetaManagedAgentsStaticBearerAuthResponse or BetaManagedAgentsEnvironmentVariableAuthResponse`

    Authentication configuration for this credential.

    - `BetaManagedAgentsMCPOAuthAuthResponse object`

      OAuth credential details for an MCP server.

      - `type: "mcp_oauth"`

      - `mcp_server_url: string`

        URL of the MCP server this credential authenticates against.

      - `expires_at: optional string or null`

        When the credential's access token expires, in RFC 3339 format. Absent if the expiry isn't known.

        format: date-time

      - `refresh: optional BetaManagedAgentsMCPOAuthRefreshResponse or null`

        Refresh token configuration, if the credential supports token refresh.

        - `client_id: string`

          The OAuth client ID used when refreshing the access token.

        - `token_endpoint: string`

          Token endpoint URL used to refresh the access token.

        - `token_endpoint_auth: BetaManagedAgentsTokenEndpointAuthNoneResponse or BetaManagedAgentsTokenEndpointAuthBasicResponse or BetaManagedAgentsTokenEndpointAuthPostResponse`

          - `BetaManagedAgentsTokenEndpointAuthNoneResponse object`

            Token endpoint requires no client authentication.

            - `type: "none"`

          - `BetaManagedAgentsTokenEndpointAuthBasicResponse object`

            Token endpoint uses HTTP Basic authentication with client credentials.

            - `type: "client_secret_basic"`

          - `BetaManagedAgentsTokenEndpointAuthPostResponse object`

            Token endpoint uses POST body authentication with client credentials.

            - `type: "client_secret_post"`

        - `resource: optional string or null`

          OAuth resource indicator.

        - `scope: optional string or null`

          OAuth scope for the refresh request.

    - `BetaManagedAgentsStaticBearerAuthResponse object`

      Static bearer token credential details for an MCP server.

      - `type: "static_bearer"`

      - `mcp_server_url: string`

        URL of the MCP server this credential authenticates against.

    - `BetaManagedAgentsEnvironmentVariableAuthResponse object`

      Environment variable credential details. The secret value is never returned.

      - `type: "environment_variable"`

      - `injection_location: BetaManagedAgentsInjectionLocationResponse`

        Where in the outbound request the secret value is substituted.

        - `body: boolean`

          Whether the placeholder is substituted in the request body.

        - `header: boolean`

          Whether the placeholder is substituted in request header values.

      - `networking: BetaManagedAgentsUnrestrictedCredentialNetworkingResponse or BetaManagedAgentsLimitedCredentialNetworkingResponse`

        Which outbound hosts can receive the substituted secret value.

        - `BetaManagedAgentsUnrestrictedCredentialNetworkingResponse object`

          The secret is substituted into requests to any host that the session's Environment network policy permits egress to.

          - `type: "unrestricted"`

        - `BetaManagedAgentsLimitedCredentialNetworkingResponse object`

          The secret is substituted only on requests to the listed hosts.

          - `type: "limited"`

          - `allowed_hosts: array of string`

            The hosts that can receive the credential's secret. The secret is substituted only into outbound requests to these hosts.

            An entry without a wildcard must match the request host exactly. A wildcard entry such as `*.example.com` matches any subdomain of `example.com` but not `example.com` itself.

      - `secret_name: string`

        Name of the environment variable.

  - `created_at: string`

    When the credential was created, in RFC 3339 format.

    format: date-time

  - `metadata: map[string]`

    Arbitrary key-value metadata attached to the credential.

  - `updated_at: string`

    When the credential was last updated, in RFC 3339 format.

    format: date-time

  - `vault_id: string`

    Identifier of the vault this credential belongs to.

  - `display_name: optional string or null`

    Human-readable name for the credential.
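
The `allowed_hosts` matching rule is easy to misread, so the sketch below models it locally. It isn't the service's implementation. The function `host_allowed` is hypothetical.

```bash
# Hypothetical helper: succeed if HOST matches any allowed_hosts entry.
# Usage: host_allowed HOST ENTRY...
host_allowed() {
  host="$1"
  shift
  for entry in "$@"; do
    case "$entry" in
      '*.'*)
        # Drop the leading "*", leaving a suffix such as ".example.com".
        suffix="${entry#?}"
        # Require at least one character before the suffix, which excludes
        # the bare domain.
        case "$host" in
          ?*"$suffix") return 0 ;;
        esac
        ;;
      "$host")
        # Entries without a wildcard must equal the host exactly.
        return 0
        ;;
    esac
  done
  return 1
}

for h in api.example.com example.com; do
  if host_allowed "$h" '*.example.com'; then
    echo "$h: substituted"
  else
    echo "$h: not substituted"
  fi
done
# api.example.com: substituted
# example.com: not substituted
```

To cover a domain and its subdomains, list both `example.com` and `*.example.com`.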

### Example

```bash
# Create a static bearer credential. Requires VAULT_ID and ANTHROPIC_API_KEY.
curl "https://api.anthropic.com/v1/vaults/$VAULT_ID/credentials" \
    -H 'Content-Type: application/json' \
    -H 'anthropic-version: 2026-10-21' \
    -H 'anthropic-beta: managed-agents-2026-04-01' \
    -H "Authorization: Bearer $ANTHROPIC_API_KEY" \
    -d '{
          "auth": {
            "token": "bearer_exampletoken",
            "mcp_server_url": "https://example-server.modelcontextprotocol.io/sse",
            "type": "static_bearer"
          },
          "display_name": "Example credential",
          "metadata": {
            "environment": "production"
          }
        }'
```

#### Response (200)

```json
{
  "id": "vcrd_011CZkZEMt8gZan2iYPQfSkw",
  "archived_at": null,
  "auth": {
    "mcp_server_url": "https://example-server.modelcontextprotocol.io/sse",
    "type": "static_bearer"
  },
  "created_at": "2026-03-15T10:00:00Z",
  "metadata": {
    "environment": "production"
  },
  "type": "vault_credential",
  "updated_at": "2026-03-15T10:00:00Z",
  "vault_id": "vlt_011CZkZDLs7fYzm1hXNPeRjv",
  "display_name": "Example credential"
}
```

### Example (Claude Platform on AWS)

```bash
# Create a static bearer credential, signing the request with AWS SigV4.
curl "https://aws-external-anthropic.$AWS_REGION.api.aws/v1/vaults/$VAULT_ID/credentials" \
    -H 'Content-Type: application/json' \
    -H 'anthropic-version: 2026-10-21' \
    -H 'anthropic-beta: managed-agents-2026-04-01' \
    --aws-sigv4 "aws:amz:$AWS_REGION:aws-external-anthropic" \
    --user "$AWS_ACCESS_KEY_ID:$AWS_SECRET_ACCESS_KEY" \
    -H "x-amz-security-token: $AWS_SESSION_TOKEN" \
    -H "anthropic-workspace-id: $ANTHROPIC_AWS_WORKSPACE_ID" \
    -d '{
          "auth": {
            "token": "bearer_exampletoken",
            "mcp_server_url": "https://example-server.modelcontextprotocol.io/sse",
            "type": "static_bearer"
          },
          "display_name": "Example credential",
          "metadata": {
            "environment": "production"
          }
        }'
```

### Example (Google Cloud, Anthropic managed)

```bash
# Create a static bearer credential, authenticating with a gcloud access token.
curl "https://claude.googleapis.com/v1/projects/$ANTHROPIC_GOOGLE_CLOUD_PROJECT/locations/global/workspaces/$ANTHROPIC_GOOGLE_CLOUD_WORKSPACE_ID/invoke/v1/vaults/$VAULT_ID/credentials" \
    -H 'Content-Type: application/json' \
    -H 'anthropic-version: 2026-10-21' \
    -H 'anthropic-beta: managed-agents-2026-04-01' \
    -H "Authorization: Bearer $(gcloud auth application-default print-access-token)" \
    -d '{
          "auth": {
            "token": "bearer_exampletoken",
            "mcp_server_url": "https://example-server.modelcontextprotocol.io/sse",
            "type": "static_bearer"
          },
          "display_name": "Example credential",
          "metadata": {
            "environment": "production"
          }
        }'
```
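
The three examples share the path `/v1/vaults/{vault_id}/credentials` and send the same body; they differ in the base URL and in how the request is authenticated. A script that targets more than one platform might select the URL as sketched below. The function name and the platform labels are hypothetical, and the URL patterns are copied from the examples.

```bash
# Hypothetical helper: print the credentials URL for a platform.
# The labels "anthropic", "aws", and "gcp" are assumed names.
credentials_url() {
  case "$1" in
    anthropic)
      base='https://api.anthropic.com'
      ;;
    aws)
      # The AWS Region is part of the hostname.
      base="https://aws-external-anthropic.$AWS_REGION.api.aws"
      ;;
    gcp)
      # The project and Workspace are part of the path prefix.
      base="https://claude.googleapis.com/v1/projects/$ANTHROPIC_GOOGLE_CLOUD_PROJECT/locations/global/workspaces/$ANTHROPIC_GOOGLE_CLOUD_WORKSPACE_ID/invoke"
      ;;
    *)
      echo "unknown platform: $1" >&2
      return 1
      ;;
  esac
  printf '%s/v1/vaults/%s/credentials\n' "$base" "$VAULT_ID"
}
```

The helper covers only the URL. Each platform still needs its own authentication options.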

## List Credentials

**GET** `/v1/vaults/{vault_id}/credentials`

Lists the credentials in the specified vault, newest first. Results are paginated.

### Path parameters

- `vault_id: string`

  Identifier of the vault to list credentials for.

### Query parameters

- `include_archived: optional boolean`

  Whether to include archived credentials in the results. Defaults to `false`.

- `limit: optional number`

  Maximum number of credentials to return per page. Defaults to 20; the maximum is 100.

  format: int32, maximum: 100

- `page: optional string`

  The `next_page` value from a previous [List Credentials](https://platform.claude.com/docs/en/api/beta/vaults/credentials/list?sdk=http) response, to get the next page. Leave it out to get the first page.
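
These parameters go in the query string, and a page token can contain characters such as `=` that are safest to URL-encode. A minimal sketch using curl's `-G` and `--data-urlencode` options follows. The function name is hypothetical, and capping `limit` on the client is an illustrative choice.

```bash
# Hypothetical helper: request one page of credentials.
# Usage: list_credentials_page [LIMIT] [INCLUDE_ARCHIVED] [PAGE]
list_credentials_page() {
  limit="${1:-20}"                 # documented default
  include_archived="${2:-false}"   # documented default
  page="${3:-}"

  # Cap the page size at the documented maximum.
  if [ "$limit" -gt 100 ]; then
    limit=100
  fi

  # Reuse the positional parameters as the list of query arguments.
  set -- --data-urlencode "limit=$limit" \
      --data-urlencode "include_archived=$include_archived"

  # Omit "page" entirely to get the first page.
  if [ -n "$page" ]; then
    set -- "$@" --data-urlencode "page=$page"
  fi

  # -G sends a GET request and appends the encoded data to the URL.
  curl -G "https://api.anthropic.com/v1/vaults/$VAULT_ID/credentials" \
      -H 'anthropic-version: 2026-10-21' \
      -H 'anthropic-beta: managed-agents-2026-04-01' \
      -H "Authorization: Bearer $ANTHROPIC_API_KEY" \
      "$@"
}
```

For example, `list_credentials_page 50 true` requests the first 50 credentials, including archived ones.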

### Headers

- `"anthropic-version": optional string`

  The version of the Claude API you want to use.

  For details, see [versioning and version history](https://platform.claude.com/docs/en/api/versioning?sdk=http).

- `"anthropic-beta": optional array of AnthropicBeta`

  This endpoint is in beta: requests must send `managed-agents-2026-04-01` in this header.

  - `string`

  - `"computer-use-2024-10-22"`

  - `"computer-use-2025-01-24"`

  - `"output-128k-2025-02-19"`

  - `"mcp-client-2025-04-04"`

  - `"mcp-client-2025-11-20"`

  - `"dev-full-thinking-2025-05-14"`

  - `"interleaved-thinking-2025-05-14"`

  - `"code-execution-2025-05-22"`

  - `"context-1m-2025-08-07"`

  - `"context-management-2025-06-27"`

  - `"model-context-window-exceeded-2025-08-26"`

  - `"fast-mode-2026-02-01"`

  - `"output-300k-2026-03-24"`

  - `"user-profiles-2026-03-24"`

  - `"user-profiles-2026-08-18"`

  - `"user-profiles-2026-09-04"`

  - `"advisor-tool-2026-03-01"`

  - `"managed-agents-2026-04-01"`

  - `"dreaming-2026-04-21"`

  - `"thinking-token-count-2026-05-13"`

  - `"server-side-fallback-2026-06-01"`

  - `"server-side-fallback-2026-07-01"`

  - `"fallback-credit-2026-06-01"`

  - `"fallback-credit-2026-07-01"`

  - `"agent-memory-2026-07-22"`

  - `"mid-conversation-tool-changes-2026-07-01"`

  - `"compact-2026-01-12"`

  - `"computer-use-2025-11-24"`

  - `"mcp-tunnels-2026-06-22"`

  - `"structured-outputs-2025-11-13"`

  - `"task-budgets-2026-03-13"`

  - `"thinking-display-updates-2026-08-18"`

  - `"mid-conversation-output-config-2026-07-01"`

  - `"thinking-binding-controls-2026-08-01"`

  - `"mid-conversation-system-clear-at-2026-08-21"`

  - `"compact-2026-09-04"`

  - `"inline-tools-2026-09-15"`

  - `"mcp-client-2026-09-15"`

  - `"ce-plugins-2026-09-01"`

  - `"spend-limit-reads-2026-09-26"`

  - `"telemetry-destinations-2026-08-11"`

  - `"webhooks-2026-10-07"`

  - `"admin-user-sign-out-2026-10-08"`

  - `"message-threads-2026-08-12"`

  - `"analytics-usage-cost-2026-08-24"`

  - `"experimental-claude-tag-2026-10-21"`

  - `"admin-ip-allowlist-2026-10-22"`

  - `"ce-claude-code-managed-settings-2026-10-06"`

  - `"ce-connectors-2026-09-16"`

  - `"ce-project-tags-2026-10-09"`

  - `"efs-2026-10-01"`

  - `"google-managed-data-controls-2026-09-01"`

  - `"mcp-client-2026-11-21"`

  - `"platform-efs-attestation-2026-11-05"`

  - `"resumption-2026-10-08"`

  - `"thinking-display-titles-2026-12-01"`

  - `"user-profiles-billing-2026-10-01"`

- `"anthropic-workspace-id": optional string`

  Optional header to select the Workspace for this request. The value is a Workspace ID (for example, `wrkspc_011CZkZaBF1tNoB5wlCeusgy`).

  Needed only when the credential that authenticates this request can act on more than one Workspace. If that credential belongs to a specific Workspace, you can omit the header; if you send it, it must match that Workspace.

### Returns

- `data: optional array of BetaManagedAgentsCredential`

  The credentials on this page, newest first.

  - `type: "vault_credential"`

  - `id: string`

    The unique ID of the credential (`vcrd_...`).

  - `archived_at: string or null`

    When the credential was archived. Null if not archived.

    format: date-time

  - `auth: BetaManagedAgentsMCPOAuthAuthResponse or BetaManagedAgentsStaticBearerAuthResponse or BetaManagedAgentsEnvironmentVariableAuthResponse`

    Authentication configuration for this credential.

    - `BetaManagedAgentsMCPOAuthAuthResponse object`

      OAuth credential details for an MCP server.

      - `type: "mcp_oauth"`

      - `mcp_server_url: string`

        URL of the MCP server this credential authenticates against.

      - `expires_at: optional string or null`

        When the credential's access token expires, in RFC 3339 format. Absent if the expiry isn't known.

        format: date-time

      - `refresh: optional BetaManagedAgentsMCPOAuthRefreshResponse or null`

        Refresh token configuration, if the credential supports token refresh.

        - `client_id: string`

          The OAuth client ID used when refreshing the access token.

        - `token_endpoint: string`

          Token endpoint URL used to refresh the access token.

        - `token_endpoint_auth: BetaManagedAgentsTokenEndpointAuthNoneResponse or BetaManagedAgentsTokenEndpointAuthBasicResponse or BetaManagedAgentsTokenEndpointAuthPostResponse`

          - `BetaManagedAgentsTokenEndpointAuthNoneResponse object`

            Token endpoint requires no client authentication.

            - `type: "none"`

          - `BetaManagedAgentsTokenEndpointAuthBasicResponse object`

            Token endpoint uses HTTP Basic authentication with client credentials.

            - `type: "client_secret_basic"`

          - `BetaManagedAgentsTokenEndpointAuthPostResponse object`

            Token endpoint uses POST body authentication with client credentials.

            - `type: "client_secret_post"`

        - `resource: optional string or null`

          OAuth resource indicator.

        - `scope: optional string or null`

          OAuth scope for the refresh request.

    - `BetaManagedAgentsStaticBearerAuthResponse object`

      Static bearer token credential details for an MCP server.

      - `type: "static_bearer"`

      - `mcp_server_url: string`

        URL of the MCP server this credential authenticates against.

    - `BetaManagedAgentsEnvironmentVariableAuthResponse object`

      Environment variable credential details. The secret value is never returned.

      - `type: "environment_variable"`

      - `injection_location: BetaManagedAgentsInjectionLocationResponse`

        Where in the outbound request the secret value is substituted.

        - `body: boolean`

          Whether the placeholder is substituted in the request body.

        - `header: boolean`

          Whether the placeholder is substituted in request header values.

      - `networking: BetaManagedAgentsUnrestrictedCredentialNetworkingResponse or BetaManagedAgentsLimitedCredentialNetworkingResponse`

        Which outbound hosts can receive the substituted secret value.

        - `BetaManagedAgentsUnrestrictedCredentialNetworkingResponse object`

          The secret is substituted into requests to any host that the session's Environment network policy permits egress to.

          - `type: "unrestricted"`

        - `BetaManagedAgentsLimitedCredentialNetworkingResponse object`

          The secret is substituted only on requests to the listed hosts.

          - `type: "limited"`

          - `allowed_hosts: array of string`

            The hosts that can receive the credential's secret. The secret is substituted only into outbound requests to these hosts.

            An entry without a wildcard must match the request host exactly. A wildcard entry such as `*.example.com` matches any subdomain of `example.com` but not `example.com` itself.

      - `secret_name: string`

        Name of the environment variable.

  - `created_at: string`

    When the credential was created, in RFC 3339 format.

    format: date-time

  - `metadata: map[string]`

    Arbitrary key-value metadata attached to the credential.

  - `updated_at: string`

    When the credential was last updated, in RFC 3339 format.

    format: date-time

  - `vault_id: string`

    Identifier of the vault this credential belongs to.

  - `display_name: optional string or null`

    Human-readable name for the credential.

- `next_page: optional string or null`

  Pagination token for the next page, or null if there are no more results. Pass it as the `page` query parameter.
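
To read every credential in a vault, keep feeding `next_page` back in as `page` until it's null or absent. The loop below is a sketch: the function name is hypothetical, and it extracts the token with `sed` instead of a JSON parser, so it assumes the token has no escape sequences and that no metadata key is named `next_page`.

```bash
# Hypothetical helper: print every page of credentials, one response at a time.
list_all_credentials() {
  page=''
  while :; do
    # Send "page" on every request except the first.
    if [ -n "$page" ]; then
      set -- --data-urlencode "page=$page"
    else
      set --
    fi

    # -f makes curl fail on HTTP errors, which ends the loop with an error.
    body=$(curl -fsS -G "https://api.anthropic.com/v1/vaults/$VAULT_ID/credentials" \
        -H 'anthropic-version: 2026-10-21' \
        -H 'anthropic-beta: managed-agents-2026-04-01' \
        -H "Authorization: Bearer $ANTHROPIC_API_KEY" \
        --data-urlencode 'limit=100' \
        "$@") || return 1
    printf '%s\n' "$body"

    # Match only a string value; null or a missing field yields an empty token.
    # Assumption: no other key in the response is named "next_page".
    page=$(printf '%s\n' "$body" |
        sed -n 's/.*"next_page"[[:space:]]*:[[:space:]]*"\([^"]*\)".*/\1/p')
    [ -n "$page" ] || break
  done
}
```

If `jq` is available, `jq -r '.next_page // empty'` is a more robust way to read the token.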

### Example

```bash
# List the first page of credentials. Requires VAULT_ID and ANTHROPIC_API_KEY.
curl "https://api.anthropic.com/v1/vaults/$VAULT_ID/credentials" \
    -H 'anthropic-version: 2026-10-21' \
    -H 'anthropic-beta: managed-agents-2026-04-01' \
    -H "Authorization: Bearer $ANTHROPIC_API_KEY"
```

#### Response (200)

```json
{
  "data": [
    {
      "id": "vcrd_011CZkZEMt8gZan2iYPQfSkw",
      "archived_at": null,
      "auth": {
        "mcp_server_url": "https://example-server.modelcontextprotocol.io/sse",
        "type": "static_bearer"
      },
      "created_at": "2026-03-15T10:00:00Z",
      "metadata": {
        "environment": "production"
      },
      "type": "vault_credential",
      "updated_at": "2026-03-15T10:00:00Z",
      "vault_id": "vlt_011CZkZDLs7fYzm1hXNPeRjv",
      "display_name": "Example credential"
    }
  ],
  "next_page": "page_MjAyNS0wNS0xNFQwMDowMDowMFo="
}
```

### Example (Claude Platform on AWS)

```bash
# List the first page of credentials, signing the request with AWS SigV4.
curl "https://aws-external-anthropic.$AWS_REGION.api.aws/v1/vaults/$VAULT_ID/credentials" \
    -H 'anthropic-version: 2026-10-21' \
    -H 'anthropic-beta: managed-agents-2026-04-01' \
    --aws-sigv4 "aws:amz:$AWS_REGION:aws-external-anthropic" \
    --user "$AWS_ACCESS_KEY_ID:$AWS_SECRET_ACCESS_KEY" \
    -H "x-amz-security-token: $AWS_SESSION_TOKEN" \
    -H "anthropic-workspace-id: $ANTHROPIC_AWS_WORKSPACE_ID"
```

### Example (Google Cloud, Anthropic managed)

```bash
# List the first page of credentials, authenticating with a gcloud access token.
curl "https://claude.googleapis.com/v1/projects/$ANTHROPIC_GOOGLE_CLOUD_PROJECT/locations/global/workspaces/$ANTHROPIC_GOOGLE_CLOUD_WORKSPACE_ID/invoke/v1/vaults/$VAULT_ID/credentials" \
    -H 'anthropic-version: 2026-10-21' \
    -H 'anthropic-beta: managed-agents-2026-04-01' \
    -H "Authorization: Bearer $(gcloud auth application-default print-access-token)"
```

## Retrieve a Credential

**GET** `/v1/vaults/{vault_id}/credentials/{credential_id}`

Retrieves a single credential from the specified vault by ID. Sensitive fields aren't included in the response.

### Path parameters

- `vault_id: string`

  Identifier of the vault containing the credential.

- `credential_id: string`

  Unique identifier of the credential to retrieve.

### Headers

- `"anthropic-version": optional string`

  The version of the Claude API you want to use.

  For details, see [versioning and version history](https://platform.claude.com/docs/en/api/versioning?sdk=http).

- `"anthropic-beta": optional array of AnthropicBeta`

  This endpoint is in beta: requests must send `managed-agents-2026-04-01` in this header.

  - `string`

  - `"computer-use-2024-10-22"`

  - `"computer-use-2025-01-24"`

  - `"output-128k-2025-02-19"`

  - `"mcp-client-2025-04-04"`

  - `"mcp-client-2025-11-20"`

  - `"dev-full-thinking-2025-05-14"`

  - `"interleaved-thinking-2025-05-14"`

  - `"code-execution-2025-05-22"`

  - `"context-1m-2025-08-07"`

  - `"context-management-2025-06-27"`

  - `"model-context-window-exceeded-2025-08-26"`

  - `"fast-mode-2026-02-01"`

  - `"output-300k-2026-03-24"`

  - `"user-profiles-2026-03-24"`

  - `"user-profiles-2026-08-18"`

  - `"user-profiles-2026-09-04"`

  - `"advisor-tool-2026-03-01"`

  - `"managed-agents-2026-04-01"`

  - `"dreaming-2026-04-21"`

  - `"thinking-token-count-2026-05-13"`

  - `"server-side-fallback-2026-06-01"`

  - `"server-side-fallback-2026-07-01"`

  - `"fallback-credit-2026-06-01"`

  - `"fallback-credit-2026-07-01"`

  - `"agent-memory-2026-07-22"`

  - `"mid-conversation-tool-changes-2026-07-01"`

  - `"compact-2026-01-12"`

  - `"computer-use-2025-11-24"`

  - `"mcp-tunnels-2026-06-22"`

  - `"structured-outputs-2025-11-13"`

  - `"task-budgets-2026-03-13"`

  - `"thinking-display-updates-2026-08-18"`

  - `"mid-conversation-output-config-2026-07-01"`

  - `"thinking-binding-controls-2026-08-01"`

  - `"mid-conversation-system-clear-at-2026-08-21"`

  - `"compact-2026-09-04"`

  - `"inline-tools-2026-09-15"`

  - `"mcp-client-2026-09-15"`

  - `"ce-plugins-2026-09-01"`

  - `"spend-limit-reads-2026-09-26"`

  - `"telemetry-destinations-2026-08-11"`

  - `"webhooks-2026-10-07"`

  - `"admin-user-sign-out-2026-10-08"`

  - `"message-threads-2026-08-12"`

  - `"analytics-usage-cost-2026-08-24"`

  - `"experimental-claude-tag-2026-10-21"`

  - `"admin-ip-allowlist-2026-10-22"`

  - `"ce-claude-code-managed-settings-2026-10-06"`

  - `"ce-connectors-2026-09-16"`

  - `"ce-project-tags-2026-10-09"`

  - `"efs-2026-10-01"`

  - `"google-managed-data-controls-2026-09-01"`

  - `"mcp-client-2026-11-21"`

  - `"platform-efs-attestation-2026-11-05"`

  - `"resumption-2026-10-08"`

  - `"thinking-display-titles-2026-12-01"`

  - `"user-profiles-billing-2026-10-01"`

- `"anthropic-workspace-id": optional string`

  Optional header to select the Workspace for this request. The value is a Workspace ID (for example, `wrkspc_011CZkZaBF1tNoB5wlCeusgy`).

  Needed only when the credential that authenticates this request can act on more than one Workspace. If that credential belongs to a specific Workspace, you can omit the header; if you send it, it must match that Workspace.

### Returns

- `BetaManagedAgentsCredential object`

  A credential stored in a vault. Sensitive fields are never returned in responses.

  - `type: "vault_credential"`

  - `id: string`

    The unique ID of the credential (`vcrd_...`).

  - `archived_at: string or null`

    When the credential was archived. Null if not archived.

    format: date-time

  - `auth: BetaManagedAgentsMCPOAuthAuthResponse or BetaManagedAgentsStaticBearerAuthResponse or BetaManagedAgentsEnvironmentVariableAuthResponse`

    Authentication configuration for this credential.

    - `BetaManagedAgentsMCPOAuthAuthResponse object`

      OAuth credential details for an MCP server.

      - `type: "mcp_oauth"`

      - `mcp_server_url: string`

        URL of the MCP server this credential authenticates against.

      - `expires_at: optional string or null`

        When the credential's access token expires, in RFC 3339 format. Absent if the expiry isn't known.

        format: date-time

      - `refresh: optional BetaManagedAgentsMCPOAuthRefreshResponse or null`

        Refresh token configuration, if the credential supports token refresh.

        - `client_id: string`

          The OAuth client ID used when refreshing the access token.

        - `token_endpoint: string`

          Token endpoint URL used to refresh the access token.

        - `token_endpoint_auth: BetaManagedAgentsTokenEndpointAuthNoneResponse or BetaManagedAgentsTokenEndpointAuthBasicResponse or BetaManagedAgentsTokenEndpointAuthPostResponse`

          - `BetaManagedAgentsTokenEndpointAuthNoneResponse object`

            Token endpoint requires no client authentication.

            - `type: "none"`

          - `BetaManagedAgentsTokenEndpointAuthBasicResponse object`

            Token endpoint uses HTTP Basic authentication with client credentials.

            - `type: "client_secret_basic"`

          - `BetaManagedAgentsTokenEndpointAuthPostResponse object`

            Token endpoint uses POST body authentication with client credentials.

            - `type: "client_secret_post"`

        - `resource: optional string or null`

          OAuth resource indicator.

        - `scope: optional string or null`

          OAuth scope for the refresh request.

    - `BetaManagedAgentsStaticBearerAuthResponse object`

      Static bearer token credential details for an MCP server.

      - `type: "static_bearer"`

      - `mcp_server_url: string`

        URL of the MCP server this credential authenticates against.

    - `BetaManagedAgentsEnvironmentVariableAuthResponse object`

      Environment variable credential details. The secret value is never returned.

      - `type: "environment_variable"`

      - `injection_location: BetaManagedAgentsInjectionLocationResponse`

        Where in the outbound request the secret value is substituted.

        - `body: boolean`

          Whether the placeholder is substituted in the request body.

        - `header: boolean`

          Whether the placeholder is substituted in request header values.

      - `networking: BetaManagedAgentsUnrestrictedCredentialNetworkingResponse or BetaManagedAgentsLimitedCredentialNetworkingResponse`

        Which outbound hosts can receive the substituted secret value.

        - `BetaManagedAgentsUnrestrictedCredentialNetworkingResponse object`

          The secret is substituted on requests to any host that the session's Environment network policy permits egress to.

          - `type: "unrestricted"`

        - `BetaManagedAgentsLimitedCredentialNetworkingResponse object`

          The secret is substituted only on requests to the listed hosts.

          - `type: "limited"`

          - `allowed_hosts: array of string`

            Destination hosts of the outbound requests into which the credential's secret is substituted.

            An entry without a wildcard must match the request host exactly. A wildcard entry such as `*.example.com` matches any subdomain of `example.com` but not `example.com` itself.

      - `secret_name: string`

        Name of the environment variable.

  - `created_at: string`

    When the credential was created, in RFC 3339 format.

    format: date-time

  - `metadata: map[string]`

    Arbitrary key-value metadata attached to the credential.

  - `updated_at: string`

    When the credential was last updated, in RFC 3339 format.

    format: date-time

  - `vault_id: string`

    Identifier of the vault this credential belongs to.

  - `display_name: optional string or null`

    Human-readable name for the credential.
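
The `allowed_hosts` matching rule for `limited` networking can be approximated locally, which may help when checking why a secret is or isn't substituted. This is a minimal sketch, not the server's implementation. The `host_matches` helper is hypothetical.

```bash
# Hypothetical helper: succeeds if host $1 matches allowed_hosts entry $2.
host_matches() {
  local host="$1"
  local entry="$2"
  local suffix
  case $entry in
    '*.'*)
      # Wildcard entry: drop the leading "*", leaving e.g. ".example.com".
      suffix=${entry#\*}
      case $host in
        # At least one character must precede the suffix, so the bare domain fails.
        ?*"$suffix") return 0 ;;
        *) return 1 ;;
      esac
      ;;
    *)
      # Non-wildcard entry: exact match.
      [ "$host" = "$entry" ]
      ;;
  esac
}

host_matches api.example.com '*.example.com' && echo 'substituted'   # prints "substituted"
host_matches example.com '*.example.com' || echo 'not substituted'   # prints "not substituted"
```

To cover both a domain and its subdomains under this rule, the list needs two entries, such as `example.com` and `*.example.com`.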

### Example

```bash
curl https://api.anthropic.com/v1/vaults/$VAULT_ID/credentials/$CREDENTIAL_ID \
    -H 'anthropic-version: 2026-10-21' \
    -H 'anthropic-beta: managed-agents-2026-04-01' \
    -H "Authorization: Bearer $ANTHROPIC_API_KEY"
```

#### Response (200)

```json
{
  "id": "vcrd_011CZkZEMt8gZan2iYPQfSkw",
  "archived_at": null,
  "auth": {
    "mcp_server_url": "https://example-server.modelcontextprotocol.io/sse",
    "type": "static_bearer"
  },
  "created_at": "2026-03-15T10:00:00Z",
  "metadata": {
    "environment": "production"
  },
  "type": "vault_credential",
  "updated_at": "2026-03-15T10:00:00Z",
  "vault_id": "vlt_011CZkZDLs7fYzm1hXNPeRjv",
  "display_name": "Example credential"
}
```

### Example (Claude Platform on AWS)

```bash
curl https://aws-external-anthropic.$AWS_REGION.api.aws/v1/vaults/$VAULT_ID/credentials/$CREDENTIAL_ID \
    -H 'anthropic-version: 2026-10-21' \
    -H 'anthropic-beta: managed-agents-2026-04-01' \
    --aws-sigv4 "aws:amz:$AWS_REGION:aws-external-anthropic" \
    --user "$AWS_ACCESS_KEY_ID:$AWS_SECRET_ACCESS_KEY" \
    -H "x-amz-security-token: $AWS_SESSION_TOKEN" \
    -H "anthropic-workspace-id: $ANTHROPIC_AWS_WORKSPACE_ID"
```

### Example (Google Cloud, Anthropic managed)

```bash
curl https://claude.googleapis.com/v1/projects/$ANTHROPIC_GOOGLE_CLOUD_PROJECT/locations/global/workspaces/$ANTHROPIC_GOOGLE_CLOUD_WORKSPACE_ID/invoke/v1/vaults/$VAULT_ID/credentials/$CREDENTIAL_ID \
    -H 'anthropic-version: 2026-10-21' \
    -H 'anthropic-beta: managed-agents-2026-04-01' \
    -H "Authorization: Bearer $(gcloud auth application-default print-access-token)"
```

## Update a Credential

**POST** `/v1/vaults/{vault_id}/credentials/{credential_id}`

Updates a credential's authentication settings, display name, or metadata.

### Path parameters

- `vault_id: string`

  Identifier of the vault containing the credential.

- `credential_id: string`

  Unique identifier of the credential to update.

### Headers

- `"anthropic-version": optional string`

  The version of the Claude API you want to use.

  Read more about [versioning and our version history](https://platform.claude.com/docs/en/api/versioning?sdk=http).

- `"anthropic-beta": optional array of AnthropicBeta`

  This endpoint is in beta: requests must send `managed-agents-2026-04-01` in this header.

  - `string`

  - `"computer-use-2024-10-22"`

  - `"computer-use-2025-01-24"`

  - `"output-128k-2025-02-19"`

  - `"mcp-client-2025-04-04"`

  - `"mcp-client-2025-11-20"`

  - `"dev-full-thinking-2025-05-14"`

  - `"interleaved-thinking-2025-05-14"`

  - `"code-execution-2025-05-22"`

  - `"context-1m-2025-08-07"`

  - `"context-management-2025-06-27"`

  - `"model-context-window-exceeded-2025-08-26"`

  - `"fast-mode-2026-02-01"`

  - `"output-300k-2026-03-24"`

  - `"user-profiles-2026-03-24"`

  - `"user-profiles-2026-08-18"`

  - `"user-profiles-2026-09-04"`

  - `"advisor-tool-2026-03-01"`

  - `"managed-agents-2026-04-01"`

  - `"dreaming-2026-04-21"`

  - `"thinking-token-count-2026-05-13"`

  - `"server-side-fallback-2026-06-01"`

  - `"server-side-fallback-2026-07-01"`

  - `"fallback-credit-2026-06-01"`

  - `"fallback-credit-2026-07-01"`

  - `"agent-memory-2026-07-22"`

  - `"mid-conversation-tool-changes-2026-07-01"`

  - `"compact-2026-01-12"`

  - `"computer-use-2025-11-24"`

  - `"mcp-tunnels-2026-06-22"`

  - `"structured-outputs-2025-11-13"`

  - `"task-budgets-2026-03-13"`

  - `"thinking-display-updates-2026-08-18"`

  - `"mid-conversation-output-config-2026-07-01"`

  - `"thinking-binding-controls-2026-08-01"`

  - `"mid-conversation-system-clear-at-2026-08-21"`

  - `"compact-2026-09-04"`

  - `"inline-tools-2026-09-15"`

  - `"mcp-client-2026-09-15"`

  - `"ce-plugins-2026-09-01"`

  - `"spend-limit-reads-2026-09-26"`

  - `"telemetry-destinations-2026-08-11"`

  - `"webhooks-2026-10-07"`

  - `"admin-user-sign-out-2026-10-08"`

  - `"message-threads-2026-08-12"`

  - `"analytics-usage-cost-2026-08-24"`

  - `"experimental-claude-tag-2026-10-21"`

  - `"admin-ip-allowlist-2026-10-22"`

  - `"ce-claude-code-managed-settings-2026-10-06"`

  - `"ce-connectors-2026-09-16"`

  - `"ce-project-tags-2026-10-09"`

  - `"efs-2026-10-01"`

  - `"google-managed-data-controls-2026-09-01"`

  - `"mcp-client-2026-11-21"`

  - `"platform-efs-attestation-2026-11-05"`

  - `"resumption-2026-10-08"`

  - `"thinking-display-titles-2026-12-01"`

  - `"user-profiles-billing-2026-10-01"`

- `"anthropic-workspace-id": optional string`

  Optional header to select the Workspace for this request. The value is a Workspace ID (for example, `wrkspc_011CZkZaBF1tNoB5wlCeusgy`).

  Only needed when the credential that authenticates this request (not the vault credential) can act on more than one Workspace. If that credential belongs to a specific Workspace, you may omit the header; if you send it, it must match that Workspace.
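
One way to combine these headers is to always send the beta header and add the Workspace header only when an ID is configured. This is a minimal sketch. The function names and the `ANTHROPIC_WORKSPACE_ID` variable are hypothetical, and it assumes curl 7.55.0 or later, which can read headers from standard input with `-H @-`.

```bash
# Hypothetical helper: prints one request header per line.
print_headers() {
  printf '%s\n' \
    'anthropic-version: 2026-10-21' \
    'anthropic-beta: managed-agents-2026-04-01'
  printf 'Authorization: Bearer %s\n' "${ANTHROPIC_API_KEY:-}"
  # ANTHROPIC_WORKSPACE_ID is an assumed variable name; skip the header when it is unset or empty.
  if [ -n "${ANTHROPIC_WORKSPACE_ID:-}" ]; then
    printf 'anthropic-workspace-id: %s\n' "$ANTHROPIC_WORKSPACE_ID"
  fi
}

# Hypothetical wrapper: sends an update using the headers printed by print_headers.
rename_credential() {
  print_headers | curl "https://api.anthropic.com/v1/vaults/$VAULT_ID/credentials/$CREDENTIAL_ID" \
      -H @- \
      -H 'Content-Type: application/json' \
      -d '{"display_name": "Example credential"}'
}
```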

### Body parameters

- `auth: optional BetaManagedAgentsMCPOAuthUpdateParams or BetaManagedAgentsStaticBearerUpdateParams or BetaManagedAgentsEnvironmentVariableUpdateParams`

  New authentication settings for the credential. The `type` must match the credential's current type, which can't be changed.

  - `BetaManagedAgentsMCPOAuthUpdateParams object`

    Parameters for updating an MCP OAuth credential. The `mcp_server_url` is immutable.

    - `type: "mcp_oauth"`

    - `access_token: optional string or null`

      The new OAuth access token to replace the stored one.

      minLength: 1, maxLength: 8192, pattern: ^[^\x00-\x1f\x7f]*$

    - `expires_at: optional string or null`

      When the credential's access token expires, in RFC 3339 format. Omit it to keep the stored expiry.

      If you send a new `access_token`, also send its `expires_at`; otherwise the new token keeps the old expiry.

      Must be in the future.

      format: date-time

    - `refresh: optional BetaManagedAgentsMCPOAuthRefreshUpdateParams or null`

      Updated refresh token configuration.

      - `refresh_token: optional string or null`

        The new OAuth refresh token to replace the stored one.

        minLength: 1, maxLength: 8192

      - `scope: optional string or null`

        The new OAuth scope for refresh requests. Send an empty string to clear the stored scope.

        maxLength: 8192

      - `token_endpoint_auth: optional BetaManagedAgentsTokenEndpointAuthBasicUpdateParam or BetaManagedAgentsTokenEndpointAuthPostUpdateParam`

        - `BetaManagedAgentsTokenEndpointAuthBasicUpdateParam object`

          Updated HTTP Basic authentication parameters for the token endpoint.

          - `type: "client_secret_basic"`

          - `client_secret: optional string or null`

            A new OAuth client secret to replace the stored one.

            The credential must already use `client_secret_basic` or `client_secret_post`. Its stored `token_endpoint_auth` type doesn't change, even if you send the other `type` with this secret.

            minLength: 1, maxLength: 512

        - `BetaManagedAgentsTokenEndpointAuthPostUpdateParam object`

          Updated POST body authentication parameters for the token endpoint.

          - `type: "client_secret_post"`

          - `client_secret: optional string or null`

            A new OAuth client secret to replace the stored one.

            The credential must already use `client_secret_basic` or `client_secret_post`. Its stored `token_endpoint_auth` type doesn't change, even if you send the other `type` with this secret.

            minLength: 1, maxLength: 512

  - `BetaManagedAgentsStaticBearerUpdateParams object`

    Parameters for updating a static bearer token credential. The `mcp_server_url` is immutable.

    - `type: "static_bearer"`

    - `token: optional string or null`

      The new static bearer token to replace the stored one.

      minLength: 1, maxLength: 8192, pattern: ^[^\x00-\x1f\x7f]*$

  - `BetaManagedAgentsEnvironmentVariableUpdateParams object`

    Parameters for updating an environment variable credential. The `secret_name` is immutable.

    - `type: "environment_variable"`

    - `injection_location: optional BetaManagedAgentsInjectionLocationUpdateParams`

      Updated injection location.

      - `body: optional boolean`

        Whether to substitute the secret when the placeholder appears in the request body.

      - `header: optional boolean`

        Whether to substitute the secret when the placeholder appears in a request header value.

    - `networking: optional BetaManagedAgentsCredentialNetworkingParams or null`

      The new networking scope, which replaces the stored one as a whole.

      - `BetaManagedAgentsUnrestrictedCredentialNetworkingParams object`

        Substitute the secret on requests to any host that the session's Environment network policy permits egress to. That policy is the only limit on where the secret can be sent.

        - `type: "unrestricted"`

      - `BetaManagedAgentsLimitedCredentialNetworkingParams object`

        Substitute the secret only on requests to the listed hosts.

        - `type: "limited"`

        - `allowed_hosts: array of string`

          Destination hosts of the outbound requests into which the credential's secret is substituted.

          Each entry is a bare hostname (`api.example.com`), an IPv4 address (`192.0.2.1`), or a `*.` wildcard (`*.example.com`). URLs, ports, paths, and IPv6 addresses aren't accepted. The list can have up to 16 entries.

    - `secret_value: optional string or null`

      The new secret value to replace the stored one.

      minLength: 1, maxLength: 4096, pattern: ^[^\x00-\x1f\x7f]*$

- `display_name: optional string or null`

  Updated human-readable name for the credential. Must be 1 to 255 characters.

  minLength: 1, maxLength: 255

- `metadata: optional map[string] or null`

  Metadata patch. Set a key to a string to upsert it, or to null to delete it. Omitted keys are preserved.
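
The `auth` variants above translate into three request body shapes for rotating a secret, one per credential type. This is a minimal sketch. All function names are hypothetical, and the escaping assumes the secrets contain no control characters, as the `pattern` constraints on `access_token`, `token`, and `secret_value` require.

```bash
# Hypothetical helper: escapes backslashes and double quotes for a JSON string.
# Assumption: no control characters, so nothing else needs escaping.
json_escape() {
  printf '%s' "$1" | sed 's/[\\"]/\\&/g'
}

# mcp_oauth: $1 = new access token, $2 = its expiry (RFC 3339, in the future).
# Sending both stops the new token from inheriting the old expiry.
oauth_update_body() {
  printf '{"auth":{"type":"mcp_oauth","access_token":"%s","expires_at":"%s"}}\n' \
    "$(json_escape "$1")" "$2"
}

# static_bearer: $1 = new token.
bearer_update_body() {
  printf '{"auth":{"type":"static_bearer","token":"%s"}}\n' "$(json_escape "$1")"
}

# environment_variable: $1 = new secret, $2 = the only host to allow.
# networking replaces the stored scope as a whole, so other hosts are dropped.
env_update_body() {
  printf '{"auth":{"type":"environment_variable","secret_value":"%s","networking":{"type":"limited","allowed_hosts":["%s"]}}}\n' \
    "$(json_escape "$1")" "$2"
}

# Hypothetical wrapper: POSTs the JSON body read from standard input.
update_credential() {
  curl "https://api.anthropic.com/v1/vaults/$VAULT_ID/credentials/$CREDENTIAL_ID" \
      -H 'Content-Type: application/json' \
      -H 'anthropic-version: 2026-10-21' \
      -H 'anthropic-beta: managed-agents-2026-04-01' \
      -H "Authorization: Bearer $ANTHROPIC_API_KEY" \
      -d @-
}
```

For example, `bearer_update_body "$NEW_TOKEN" | update_credential` would rotate a `static_bearer` credential (`NEW_TOKEN` is a placeholder). Piping the body keeps the new secret out of curl's command-line arguments. Pick the builder that matches the credential's current `type`, since the type can't be changed.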

### Returns

- `BetaManagedAgentsCredential object`

  A credential stored in a vault. Sensitive fields are never returned in responses.

  - `type: "vault_credential"`

  - `id: string`

    The unique ID of the credential (`vcrd_...`).

  - `archived_at: string or null`

    When the credential was archived. Null if not archived.

    format: date-time

  - `auth: BetaManagedAgentsMCPOAuthAuthResponse or BetaManagedAgentsStaticBearerAuthResponse or BetaManagedAgentsEnvironmentVariableAuthResponse`

    Authentication configuration for this credential.

    - `BetaManagedAgentsMCPOAuthAuthResponse object`

      OAuth credential details for an MCP server.

      - `type: "mcp_oauth"`

      - `mcp_server_url: string`

        URL of the MCP server this credential authenticates against.

      - `expires_at: optional string or null`

        When the credential's access token expires, in RFC 3339 format. Absent if the expiry isn't known.

        format: date-time

      - `refresh: optional BetaManagedAgentsMCPOAuthRefreshResponse or null`

        Refresh token configuration, if the credential supports token refresh.

        - `client_id: string`

          The OAuth client ID used when refreshing the access token.

        - `token_endpoint: string`

          Token endpoint URL used to refresh the access token.

        - `token_endpoint_auth: BetaManagedAgentsTokenEndpointAuthNoneResponse or BetaManagedAgentsTokenEndpointAuthBasicResponse or BetaManagedAgentsTokenEndpointAuthPostResponse`

          - `BetaManagedAgentsTokenEndpointAuthNoneResponse object`

            Token endpoint requires no client authentication.

            - `type: "none"`

          - `BetaManagedAgentsTokenEndpointAuthBasicResponse object`

            Token endpoint uses HTTP Basic authentication with client credentials.

            - `type: "client_secret_basic"`

          - `BetaManagedAgentsTokenEndpointAuthPostResponse object`

            Token endpoint uses POST body authentication with client credentials.

            - `type: "client_secret_post"`

        - `resource: optional string or null`

          OAuth resource indicator.

        - `scope: optional string or null`

          OAuth scope for the refresh request.

    - `BetaManagedAgentsStaticBearerAuthResponse object`

      Static bearer token credential details for an MCP server.

      - `type: "static_bearer"`

      - `mcp_server_url: string`

        URL of the MCP server this credential authenticates against.

    - `BetaManagedAgentsEnvironmentVariableAuthResponse object`

      Environment variable credential details. The secret value is never returned.

      - `type: "environment_variable"`

      - `injection_location: BetaManagedAgentsInjectionLocationResponse`

        Where in the outbound request the secret value is substituted.

        - `body: boolean`

          Whether the placeholder is substituted in the request body.

        - `header: boolean`

          Whether the placeholder is substituted in request header values.

      - `networking: BetaManagedAgentsUnrestrictedCredentialNetworkingResponse or BetaManagedAgentsLimitedCredentialNetworkingResponse`

        Outbound hosts for which the secret value is substituted.

        - `BetaManagedAgentsUnrestrictedCredentialNetworkingResponse object`

          The secret is substituted on requests to any host that the session's Environment network policy permits egress to.

          - `type: "unrestricted"`

        - `BetaManagedAgentsLimitedCredentialNetworkingResponse object`

          The secret is substituted only on requests to the listed hosts.

          - `type: "limited"`

          - `allowed_hosts: array of string`

            Destination hosts of the outbound requests into which the credential's secret is substituted.

            An entry without a wildcard must match the request host exactly. A wildcard entry such as `*.example.com` matches any subdomain of `example.com` but not `example.com` itself.

      - `secret_name: string`

        Name of the environment variable.

  - `created_at: string`

    When the credential was created, in RFC 3339 format.

    format: date-time

  - `metadata: map[string]`

    Arbitrary key-value metadata attached to the credential.

  - `updated_at: string`

    When the credential was last updated, in RFC 3339 format.

    format: date-time

  - `vault_id: string`

    Identifier of the vault this credential belongs to.

  - `display_name: optional string or null`

    Human-readable name for the credential.
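
Because the response never includes the token itself, `expires_at` is one non-secret field you can inspect after updating an `mcp_oauth` credential. This is a minimal sketch. The `token_expiry` helper and the sample timestamp are hypothetical, and the text match assumes no `metadata` key is also named `expires_at`; a JSON parser would be more robust.

```bash
# Hypothetical helper: reads a credential response on standard input and prints
# its expires_at value, or "unknown" when the field is absent or null.
# Assumption: "expires_at" appears only inside the auth object.
token_expiry() {
  local value
  value=$(sed -n 's/.*"expires_at"[[:space:]]*:[[:space:]]*"\([^"]*\)".*/\1/p' | head -n 1)
  printf '%s\n' "${value:-unknown}"
}

# Trimmed, made-up responses for illustration.
echo '{"auth":{"type":"mcp_oauth","expires_at":"2030-01-01T00:00:00Z"}}' | token_expiry  # prints "2030-01-01T00:00:00Z"
echo '{"auth":{"type":"mcp_oauth"}}' | token_expiry                                      # prints "unknown"
```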

### Example

```bash
curl https://api.anthropic.com/v1/vaults/$VAULT_ID/credentials/$CREDENTIAL_ID \
    -H 'Content-Type: application/json' \
    -H 'anthropic-version: 2026-10-21' \
    -H 'anthropic-beta: managed-agents-2026-04-01' \
    -H "Authorization: Bearer $ANTHROPIC_API_KEY" \
    -d '{
          "display_name": "Example credential",
          "metadata": {
            "environment": "production"
          }
        }'
```

#### Response (200)

```json
{
  "id": "vcrd_011CZkZEMt8gZan2iYPQfSkw",
  "archived_at": null,
  "auth": {
    "mcp_server_url": "https://example-server.modelcontextprotocol.io/sse",
    "type": "static_bearer"
  },
  "created_at": "2026-03-15T10:00:00Z",
  "metadata": {
    "environment": "production"
  },
  "type": "vault_credential",
  "updated_at": "2026-03-15T10:00:00Z",
  "vault_id": "vlt_011CZkZDLs7fYzm1hXNPeRjv",
  "display_name": "Example credential"
}
```
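
Since `metadata` is applied as a patch, a single request can upsert one key and delete another. This is a minimal sketch. The function names and the `team` and `legacy_owner` keys are hypothetical, and it assumes keys and values contain no characters that need JSON escaping.

```bash
# Hypothetical helper: sets key $1 to value $2 and deletes key $3 by sending null.
# Assumption: the arguments need no JSON escaping.
metadata_patch_body() {
  printf '{"metadata":{"%s":"%s","%s":null}}\n' "$1" "$2" "$3"
}

# Hypothetical wrapper: sends the patch to the update endpoint.
patch_metadata() {
  curl "https://api.anthropic.com/v1/vaults/$VAULT_ID/credentials/$CREDENTIAL_ID" \
      -H 'Content-Type: application/json' \
      -H 'anthropic-version: 2026-10-21' \
      -H 'anthropic-beta: managed-agents-2026-04-01' \
      -H "Authorization: Bearer $ANTHROPIC_API_KEY" \
      -d "$(metadata_patch_body "$1" "$2" "$3")"
}

metadata_patch_body team payments legacy_owner
# prints {"metadata":{"team":"payments","legacy_owner":null}}
```

The patch doesn't mention `environment`, so on the credential above that key should keep its value of `production`.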

### Example (Claude Platform on AWS)

```bash
curl https://aws-external-anthropic.$AWS_REGION.api.aws/v1/vaults/$VAULT_ID/credentials/$CREDENTIAL_ID \
    -H 'Content-Type: application/json' \
    -H 'anthropic-version: 2026-10-21' \
    -H 'anthropic-beta: managed-agents-2026-04-01' \
    --aws-sigv4 "aws:amz:$AWS_REGION:aws-external-anthropic" \
    --user "$AWS_ACCESS_KEY_ID:$AWS_SECRET_ACCESS_KEY" \
    -H "x-amz-security-token: $AWS_SESSION_TOKEN" \
    -H "anthropic-workspace-id: $ANTHROPIC_AWS_WORKSPACE_ID" \
    -d '{
          "display_name": "Example credential",
          "metadata": {
            "environment": "production"
          }
        }'
```

### Example (Google Cloud, Anthropic managed)

```bash
curl https://claude.googleapis.com/v1/projects/$ANTHROPIC_GOOGLE_CLOUD_PROJECT/locations/global/workspaces/$ANTHROPIC_GOOGLE_CLOUD_WORKSPACE_ID/invoke/v1/vaults/$VAULT_ID/credentials/$CREDENTIAL_ID \
    -H 'Content-Type: application/json' \
    -H 'anthropic-version: 2026-10-21' \
    -H 'anthropic-beta: managed-agents-2026-04-01' \
    -H "Authorization: Bearer $(gcloud auth application-default print-access-token)" \
    -d '{
          "display_name": "Example credential",
          "metadata": {
            "environment": "production"
          }
        }'
```

## Delete a Credential

**DELETE** `/v1/vaults/{vault_id}/credentials/{credential_id}`

Deletes a credential from a vault.

### Path parameters

- `vault_id: string`

  Identifier of the vault containing the credential.

- `credential_id: string`

  Unique identifier of the credential to delete.

### Headers

- `"anthropic-version": optional string`

  The version of the Claude API you want to use.

  Read more about [versioning and our version history](https://platform.claude.com/docs/en/api/versioning?sdk=http).

- `"anthropic-beta": optional array of AnthropicBeta`

  This endpoint is in beta: requests must send `managed-agents-2026-04-01` in this header.

  - `string`

  - `"computer-use-2024-10-22"`

  - `"computer-use-2025-01-24"`

  - `"output-128k-2025-02-19"`

  - `"mcp-client-2025-04-04"`

  - `"mcp-client-2025-11-20"`

  - `"dev-full-thinking-2025-05-14"`

  - `"interleaved-thinking-2025-05-14"`

  - `"code-execution-2025-05-22"`

  - `"context-1m-2025-08-07"`

  - `"context-management-2025-06-27"`

  - `"model-context-window-exceeded-2025-08-26"`

  - `"fast-mode-2026-02-01"`

  - `"output-300k-2026-03-24"`

  - `"user-profiles-2026-03-24"`

  - `"user-profiles-2026-08-18"`

  - `"user-profiles-2026-09-04"`

  - `"advisor-tool-2026-03-01"`

  - `"managed-agents-2026-04-01"`

  - `"dreaming-2026-04-21"`

  - `"thinking-token-count-2026-05-13"`

  - `"server-side-fallback-2026-06-01"`

  - `"server-side-fallback-2026-07-01"`

  - `"fallback-credit-2026-06-01"`

  - `"fallback-credit-2026-07-01"`

  - `"agent-memory-2026-07-22"`

  - `"mid-conversation-tool-changes-2026-07-01"`

  - `"compact-2026-01-12"`

  - `"computer-use-2025-11-24"`

  - `"mcp-tunnels-2026-06-22"`

  - `"structured-outputs-2025-11-13"`

  - `"task-budgets-2026-03-13"`

  - `"thinking-display-updates-2026-08-18"`

  - `"mid-conversation-output-config-2026-07-01"`

  - `"thinking-binding-controls-2026-08-01"`

  - `"mid-conversation-system-clear-at-2026-08-21"`

  - `"compact-2026-09-04"`

  - `"inline-tools-2026-09-15"`

  - `"mcp-client-2026-09-15"`

  - `"ce-plugins-2026-09-01"`

  - `"spend-limit-reads-2026-09-26"`

  - `"telemetry-destinations-2026-08-11"`

  - `"webhooks-2026-10-07"`

  - `"admin-user-sign-out-2026-10-08"`

  - `"message-threads-2026-08-12"`

  - `"analytics-usage-cost-2026-08-24"`

  - `"experimental-claude-tag-2026-10-21"`

  - `"admin-ip-allowlist-2026-10-22"`

  - `"ce-claude-code-managed-settings-2026-10-06"`

  - `"ce-connectors-2026-09-16"`

  - `"ce-project-tags-2026-10-09"`

  - `"efs-2026-10-01"`

  - `"google-managed-data-controls-2026-09-01"`

  - `"mcp-client-2026-11-21"`

  - `"platform-efs-attestation-2026-11-05"`

  - `"resumption-2026-10-08"`

  - `"thinking-display-titles-2026-12-01"`

  - `"user-profiles-billing-2026-10-01"`

- `"anthropic-workspace-id": optional string`

  Optional header to select the Workspace for this request. The value is a Workspace ID (for example, `wrkspc_011CZkZaBF1tNoB5wlCeusgy`).

  Only needed when the credential that authenticates this request (not the vault credential) can act on more than one Workspace. If that credential belongs to a specific Workspace, you may omit the header; if you send it, it must match that Workspace.

### Returns

- `BetaManagedAgentsDeletedCredential object`

  Confirmation of a deleted credential.

  - `type: "vault_credential_deleted"`

  - `vault_credential_id: string`

    The unique ID of the deleted credential (`vcrd_...`).

  - `id: string`

    **Deprecated**: Use `vault_credential_id` instead; `id` always has the same value.

    The unique ID of the deleted credential (`vcrd_...`).
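
A script that confirms a deletion can read `vault_credential_id` rather than the deprecated `id`. This is a minimal sketch. The function names are hypothetical, and the text match assumes the flat response shape listed above.

```bash
# Hypothetical helper: prints vault_credential_id from a delete response on standard input.
# Assumption: the response is the flat object described above.
deleted_id() {
  sed -n 's/.*"vault_credential_id"[[:space:]]*:[[:space:]]*"\([^"]*\)".*/\1/p'
}

# Hypothetical wrapper: succeeds only if the confirmation names the requested credential.
delete_credential() {
  local confirmed
  # -f makes curl fail without output on HTTP error statuses, leaving confirmed empty.
  confirmed=$(curl -fsS "https://api.anthropic.com/v1/vaults/$VAULT_ID/credentials/$CREDENTIAL_ID" \
      -X DELETE \
      -H 'anthropic-version: 2026-10-21' \
      -H 'anthropic-beta: managed-agents-2026-04-01' \
      -H "Authorization: Bearer $ANTHROPIC_API_KEY" | deleted_id)
  [ "$confirmed" = "$CREDENTIAL_ID" ]
}
```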

### Example

```bash
curl https://api.anthropic.com/v1/vaults/$VAULT_ID/credentials/$CREDENTIAL_ID \
    -X DELETE \
    -H 'anthropic-version: 2026-10-21' \
    -H 'anthropic-beta: managed-agents-2026-04-01' \
    -H "Authorization: Bearer $ANTHROPIC_API_KEY"
```

#### Response (200)

```json
{
  "id": "vcrd_011CZkZEMt8gZan2iYPQfSkw",
  "type": "vault_credential_deleted",
  "vault_credential_id": "vcrd_011CZkZEMt8gZan2iYPQfSkw"
}
```

### Example (Claude Platform on AWS)

```bash
curl https://aws-external-anthropic.$AWS_REGION.api.aws/v1/vaults/$VAULT_ID/credentials/$CREDENTIAL_ID \
    -X DELETE \
    -H 'anthropic-version: 2026-10-21' \
    -H 'anthropic-beta: managed-agents-2026-04-01' \
    --aws-sigv4 "aws:amz:$AWS_REGION:aws-external-anthropic" \
    --user "$AWS_ACCESS_KEY_ID:$AWS_SECRET_ACCESS_KEY" \
    -H "x-amz-security-token: $AWS_SESSION_TOKEN" \
    -H "anthropic-workspace-id: $ANTHROPIC_AWS_WORKSPACE_ID"
```

### Example (Google Cloud, Anthropic managed)

```bash
curl https://claude.googleapis.com/v1/projects/$ANTHROPIC_GOOGLE_CLOUD_PROJECT/locations/global/workspaces/$ANTHROPIC_GOOGLE_CLOUD_WORKSPACE_ID/invoke/v1/vaults/$VAULT_ID/credentials/$CREDENTIAL_ID \
    -X DELETE \
    -H 'anthropic-version: 2026-10-21' \
    -H 'anthropic-beta: managed-agents-2026-04-01' \
    -H "Authorization: Bearer $(gcloud auth application-default print-access-token)"
```

## Archive a Credential

**POST** `/v1/vaults/{vault_id}/credentials/{credential_id}/archive`

Archives a credential and returns the credential object.

### Path parameters

- `vault_id: string`

  Identifier of the vault containing the credential.

- `credential_id: string`

  Unique identifier of the credential to archive.

### Headers

- `"anthropic-version": optional string`

  The version of the Claude API you want to use.

  Read more about [versioning and our version history](https://platform.claude.com/docs/en/api/versioning?sdk=http).

- `"anthropic-beta": optional array of AnthropicBeta`

  This endpoint is in beta: requests must send `managed-agents-2026-04-01` in this header.

  - `string`

  - `"computer-use-2024-10-22"`

  - `"computer-use-2025-01-24"`

  - `"output-128k-2025-02-19"`

  - `"mcp-client-2025-04-04"`

  - `"mcp-client-2025-11-20"`

  - `"dev-full-thinking-2025-05-14"`

  - `"interleaved-thinking-2025-05-14"`

  - `"code-execution-2025-05-22"`

  - `"context-1m-2025-08-07"`

  - `"context-management-2025-06-27"`

  - `"model-context-window-exceeded-2025-08-26"`

  - `"fast-mode-2026-02-01"`

  - `"output-300k-2026-03-24"`

  - `"user-profiles-2026-03-24"`

  - `"user-profiles-2026-08-18"`

  - `"user-profiles-2026-09-04"`

  - `"advisor-tool-2026-03-01"`

  - `"managed-agents-2026-04-01"`

  - `"dreaming-2026-04-21"`

  - `"thinking-token-count-2026-05-13"`

  - `"server-side-fallback-2026-06-01"`

  - `"server-side-fallback-2026-07-01"`

  - `"fallback-credit-2026-06-01"`

  - `"fallback-credit-2026-07-01"`

  - `"agent-memory-2026-07-22"`

  - `"mid-conversation-tool-changes-2026-07-01"`

  - `"compact-2026-01-12"`

  - `"computer-use-2025-11-24"`

  - `"mcp-tunnels-2026-06-22"`

  - `"structured-outputs-2025-11-13"`

  - `"task-budgets-2026-03-13"`

  - `"thinking-display-updates-2026-08-18"`

  - `"mid-conversation-output-config-2026-07-01"`

  - `"thinking-binding-controls-2026-08-01"`

  - `"mid-conversation-system-clear-at-2026-08-21"`

  - `"compact-2026-09-04"`

  - `"inline-tools-2026-09-15"`

  - `"mcp-client-2026-09-15"`

  - `"ce-plugins-2026-09-01"`

  - `"spend-limit-reads-2026-09-26"`

  - `"telemetry-destinations-2026-08-11"`

  - `"webhooks-2026-10-07"`

  - `"admin-user-sign-out-2026-10-08"`

  - `"message-threads-2026-08-12"`

  - `"analytics-usage-cost-2026-08-24"`

  - `"experimental-claude-tag-2026-10-21"`

  - `"admin-ip-allowlist-2026-10-22"`

  - `"ce-claude-code-managed-settings-2026-10-06"`

  - `"ce-connectors-2026-09-16"`

  - `"ce-project-tags-2026-10-09"`

  - `"efs-2026-10-01"`

  - `"google-managed-data-controls-2026-09-01"`

  - `"mcp-client-2026-11-21"`

  - `"platform-efs-attestation-2026-11-05"`

  - `"resumption-2026-10-08"`

  - `"thinking-display-titles-2026-12-01"`

  - `"user-profiles-billing-2026-10-01"`

- `"anthropic-workspace-id": optional string`

  Optional header to select the Workspace for this request. The value is a Workspace ID (for example, `wrkspc_011CZkZaBF1tNoB5wlCeusgy`).

  Only needed when the credential that authenticates this request (not the vault credential) can act on more than one Workspace. If that credential belongs to a specific Workspace, you may omit the header; if you send it, it must match that Workspace.

### Returns

- `BetaManagedAgentsCredential object`

  A credential stored in a vault. Sensitive fields are never returned in responses.

  - `type: "vault_credential"`

  - `id: string`

    The unique ID of the credential (`vcrd_...`).

  - `archived_at: string or null`

    When the credential was archived. Null if not archived.

    format: date-time

  - `auth: BetaManagedAgentsMCPOAuthAuthResponse or BetaManagedAgentsStaticBearerAuthResponse or BetaManagedAgentsEnvironmentVariableAuthResponse`

    Authentication configuration for this credential.

    - `BetaManagedAgentsMCPOAuthAuthResponse object`

      OAuth credential details for an MCP server.

      - `type: "mcp_oauth"`

      - `mcp_server_url: string`

        URL of the MCP server this credential authenticates against.

      - `expires_at: optional string or null`

        When the credential's access token expires, in RFC 3339 format. Absent if the expiry isn't known.

        format: date-time

      - `refresh: optional BetaManagedAgentsMCPOAuthRefreshResponse or null`

        Refresh token configuration, if the credential supports token refresh.

        - `client_id: string`

          The OAuth client ID used when refreshing the access token.

        - `token_endpoint: string`

          Token endpoint URL used to refresh the access token.

        - `token_endpoint_auth: BetaManagedAgentsTokenEndpointAuthNoneResponse or BetaManagedAgentsTokenEndpointAuthBasicResponse or BetaManagedAgentsTokenEndpointAuthPostResponse`

          - `BetaManagedAgentsTokenEndpointAuthNoneResponse object`

            Token endpoint requires no client authentication.

            - `type: "none"`

          - `BetaManagedAgentsTokenEndpointAuthBasicResponse object`

            Token endpoint uses HTTP Basic authentication with client credentials.

            - `type: "client_secret_basic"`

          - `BetaManagedAgentsTokenEndpointAuthPostResponse object`

            Token endpoint uses POST body authentication with client credentials.

            - `type: "client_secret_post"`

        - `resource: optional string or null`

          OAuth resource indicator.

        - `scope: optional string or null`

          OAuth scope for the refresh request.

    - `BetaManagedAgentsStaticBearerAuthResponse object`

      Static bearer token credential details for an MCP server.

      - `type: "static_bearer"`

      - `mcp_server_url: string`

        URL of the MCP server this credential authenticates against.

    - `BetaManagedAgentsEnvironmentVariableAuthResponse object`

      Environment variable credential details. The secret value is never returned.

      - `type: "environment_variable"`

      - `injection_location: BetaManagedAgentsInjectionLocationResponse`

        Where in the outbound request the secret value is substituted.

        - `body: boolean`

          Whether the placeholder is substituted in the request body.

        - `header: boolean`

          Whether the placeholder is substituted in request header values.

      - `networking: BetaManagedAgentsUnrestrictedCredentialNetworkingResponse or BetaManagedAgentsLimitedCredentialNetworkingResponse`

        Outbound hosts for which the secret value is substituted.

        - `BetaManagedAgentsUnrestrictedCredentialNetworkingResponse object`

          The secret is substituted on requests to any host that the session's Environment network policy permits egress to.

          - `type: "unrestricted"`

        - `BetaManagedAgentsLimitedCredentialNetworkingResponse object`

          The secret is substituted only on requests to the listed hosts.

          - `type: "limited"`

          - `allowed_hosts: array of string`

            Destination hosts of the outbound requests into which the credential's secret is substituted.

            An entry without a wildcard must match the request host exactly. A wildcard entry such as `*.example.com` matches any subdomain of `example.com` but not `example.com` itself.

      - `secret_name: string`

        Name of the environment variable.

  - `created_at: string`

    When the credential was created, in RFC 3339 format.

    format: date-time

  - `metadata: map[string]`

    Arbitrary key-value metadata attached to the credential.

  - `updated_at: string`

    When the credential was last updated, in RFC 3339 format.

    format: date-time

  - `vault_id: string`

    Identifier of the vault this credential belongs to.

  - `display_name: optional string or null`

    Human-readable name for the credential.
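
The `archived_at` field shows the archive state: a timestamp when the credential is archived, null otherwise. This is a minimal sketch of checking it. The function names are hypothetical, and the text match assumes no `metadata` key is also named `archived_at`.

```bash
# Hypothetical helper: succeeds if archived_at in the response on standard input is a string.
# Assumption: "archived_at" appears only as the top-level field.
is_archived() {
  grep -Eq '"archived_at"[[:space:]]*:[[:space:]]*"'
}

# Hypothetical wrapper: archives the credential, then checks the returned object.
archive_credential() {
  local response
  response=$(curl -fsS "https://api.anthropic.com/v1/vaults/$VAULT_ID/credentials/$CREDENTIAL_ID/archive" \
      -X POST \
      -H 'Content-Length: 0' \
      -H 'anthropic-version: 2026-10-21' \
      -H 'anthropic-beta: managed-agents-2026-04-01' \
      -H "Authorization: Bearer $ANTHROPIC_API_KEY") || return 1
  printf '%s\n' "$response" | is_archived
}
```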

### Example

```bash
curl https://api.anthropic.com/v1/vaults/$VAULT_ID/credentials/$CREDENTIAL_ID/archive \
    -X POST \
    -H 'Content-Length: 0' \
    -H 'anthropic-version: 2026-10-21' \
    -H 'anthropic-beta: managed-agents-2026-04-01' \
    -H "Authorization: Bearer $ANTHROPIC_API_KEY"
```

#### Response (200)

```json
{
  "id": "vcrd_011CZkZEMt8gZan2iYPQfSkw",
  "archived_at": null,
  "auth": {
    "mcp_server_url": "https://example-server.modelcontextprotocol.io/sse",
    "type": "static_bearer"
  },
  "created_at": "2026-03-15T10:00:00Z",
  "metadata": {
    "environment": "production"
  },
  "type": "vault_credential",
  "updated_at": "2026-03-15T10:00:00Z",
  "vault_id": "vlt_011CZkZDLs7fYzm1hXNPeRjv",
  "display_name": "Example credential"
}
```

### Example (Claude Platform on AWS)

```bash
curl https://aws-external-anthropic.$AWS_REGION.api.aws/v1/vaults/$VAULT_ID/credentials/$CREDENTIAL_ID/archive \
    -X POST \
    -H 'anthropic-version: 2026-10-21' \
    -H 'anthropic-beta: managed-agents-2026-04-01' \
    --aws-sigv4 "aws:amz:$AWS_REGION:aws-external-anthropic" \
    --user "$AWS_ACCESS_KEY_ID:$AWS_SECRET_ACCESS_KEY" \
    -H "x-amz-security-token: $AWS_SESSION_TOKEN" \
    -H "anthropic-workspace-id: $ANTHROPIC_AWS_WORKSPACE_ID"
```

### Example (Google Cloud, Anthropic managed)

```bash
curl https://claude.googleapis.com/v1/projects/$ANTHROPIC_GOOGLE_CLOUD_PROJECT/locations/global/workspaces/$ANTHROPIC_GOOGLE_CLOUD_WORKSPACE_ID/invoke/v1/vaults/$VAULT_ID/credentials/$CREDENTIAL_ID/archive \
    -X POST \
    -H 'Content-Length: 0' \
    -H 'anthropic-version: 2026-10-21' \
    -H 'anthropic-beta: managed-agents-2026-04-01' \
    -H "Authorization: Bearer $(gcloud auth application-default print-access-token)"
```

## Validate an MCP OAuth Credential

**POST** `/v1/vaults/{vault_id}/credentials/{credential_id}/mcp_oauth_validate`

Probe a credential against its configured MCP server and report whether it authenticates.

### Path parameters

- `vault_id: string`

  Identifier of the vault containing the credential.

- `credential_id: string`

  Unique identifier of the credential to validate.

### Headers

- `"anthropic-version": optional string`

  The version of the Claude API you want to use.

  Read more about versioning and our version history [here](https://platform.claude.com/docs/en/api/versioning?sdk=http).

- `"anthropic-beta": optional array of AnthropicBeta`

  This endpoint is in beta: requests must send `managed-agents-2026-04-01` in this header.

  - `string`

  - `"computer-use-2024-10-22"`

  - `"computer-use-2025-01-24"`

  - `"output-128k-2025-02-19"`

  - `"mcp-client-2025-04-04"`

  - `"mcp-client-2025-11-20"`

  - `"dev-full-thinking-2025-05-14"`

  - `"interleaved-thinking-2025-05-14"`

  - `"code-execution-2025-05-22"`

  - `"context-1m-2025-08-07"`

  - `"context-management-2025-06-27"`

  - `"model-context-window-exceeded-2025-08-26"`

  - `"fast-mode-2026-02-01"`

  - `"output-300k-2026-03-24"`

  - `"user-profiles-2026-03-24"`

  - `"user-profiles-2026-08-18"`

  - `"user-profiles-2026-09-04"`

  - `"advisor-tool-2026-03-01"`

  - `"managed-agents-2026-04-01"`

  - `"dreaming-2026-04-21"`

  - `"thinking-token-count-2026-05-13"`

  - `"server-side-fallback-2026-06-01"`

  - `"server-side-fallback-2026-07-01"`

  - `"fallback-credit-2026-06-01"`

  - `"fallback-credit-2026-07-01"`

  - `"agent-memory-2026-07-22"`

  - `"mid-conversation-tool-changes-2026-07-01"`

  - `"compact-2026-01-12"`

  - `"computer-use-2025-11-24"`

  - `"mcp-tunnels-2026-06-22"`

  - `"structured-outputs-2025-11-13"`

  - `"task-budgets-2026-03-13"`

  - `"thinking-display-updates-2026-08-18"`

  - `"mid-conversation-output-config-2026-07-01"`

  - `"thinking-binding-controls-2026-08-01"`

  - `"mid-conversation-system-clear-at-2026-08-21"`

  - `"compact-2026-09-04"`

  - `"inline-tools-2026-09-15"`

  - `"mcp-client-2026-09-15"`

  - `"ce-plugins-2026-09-01"`

  - `"spend-limit-reads-2026-09-26"`

  - `"telemetry-destinations-2026-08-11"`

  - `"webhooks-2026-10-07"`

  - `"admin-user-sign-out-2026-10-08"`

  - `"message-threads-2026-08-12"`

  - `"analytics-usage-cost-2026-08-24"`

  - `"experimental-claude-tag-2026-10-21"`

  - `"admin-ip-allowlist-2026-10-22"`

  - `"ce-claude-code-managed-settings-2026-10-06"`

  - `"ce-connectors-2026-09-16"`

  - `"ce-project-tags-2026-10-09"`

  - `"efs-2026-10-01"`

  - `"google-managed-data-controls-2026-09-01"`

  - `"mcp-client-2026-11-21"`

  - `"platform-efs-attestation-2026-11-05"`

  - `"resumption-2026-10-08"`

  - `"thinking-display-titles-2026-12-01"`

  - `"user-profiles-billing-2026-10-01"`

- `"anthropic-workspace-id": optional string`

  Optional header to select the Workspace for this request. The value is a Workspace ID (for example, `wrkspc_011CZkZaBF1tNoB5wlCeusgy`).

  Only needed when the credential that authenticates the request can act on more than one Workspace. If that credential belongs to a specific Workspace, you can omit the header; if you send it, it must match that Workspace.
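
Because `anthropic-workspace-id` is optional, a script can add it only when a Workspace ID is supplied. The following is a minimal sketch; the `validate_credential` function and its arguments are hypothetical, and it assumes `ANTHROPIC_API_KEY` is set in the environment.

```bash
# Hypothetical helper: call the validate endpoint, selecting a Workspace only if one is given.
validate_credential() {
  local vault_id=$1 credential_id=$2 workspace_id=${3:-}
  local args=(
    -X POST
    -H 'Content-Length: 0'
    -H 'anthropic-version: 2026-10-21'
    -H 'anthropic-beta: managed-agents-2026-04-01'
    -H "Authorization: Bearer $ANTHROPIC_API_KEY"  # assumed to be set by the caller
  )
  # Leave the header out entirely when no Workspace ID was passed.
  if [[ -n $workspace_id ]]; then
    args+=(-H "anthropic-workspace-id: $workspace_id")
  fi
  curl "https://api.anthropic.com/v1/vaults/$vault_id/credentials/$credential_id/mcp_oauth_validate" "${args[@]}"
}
```

For example, `validate_credential "$VAULT_ID" "$CREDENTIAL_ID" wrkspc_011CZkZaBF1tNoB5wlCeusgy` sends the header, and the same call without the third argument omits it.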

### Returns

- `BetaManagedAgentsCredentialValidation object`

  Result of live-probing a credential against its configured MCP server.

  - `type: "vault_credential_validation"`

  - `credential_id: string`

    Unique identifier of the credential that was validated.

  - `has_refresh_token: boolean`

    Whether the credential has a refresh token configured.

  - `mcp_probe: BetaManagedAgentsMCPProbe or null`

    Details of the MCP probe step that failed, or `null` if the probe succeeded or there was no access token to test.

    - `http_response: BetaManagedAgentsRefreshHTTPResponse or null`

      The HTTP error response from the MCP server, or `null` if the MCP server didn't return one for the failing step, for example after a timeout or a DNS or TLS failure.

      - `body: string`

        Response body, with sensitive values scrubbed. May be truncated.

      - `body_truncated: boolean`

        Whether `body` was truncated.

      - `content_type: string`

        Value of the `Content-Type` response header.

      - `status_code: number`

        HTTP status code.

        format: int32

    - `method: string`

      The MCP method that failed (for example, `initialize` or `tools/list`).

  - `refresh: BetaManagedAgentsRefreshObject or null`

    Details of the refresh-token exchange attempted after a 401 response, or `null` if no refresh was attempted.

    - `http_response: BetaManagedAgentsRefreshHTTPResponse or null`

      The captured HTTP error response from the token endpoint. Populated only when `status` is `failed`.

    - `status: "succeeded" or "failed" or "connect_error" or "no_refresh_token"`

      Outcome of the refresh attempt.

      - `"succeeded"`

        The token endpoint returned a new access token.

      - `"failed"`

        The token endpoint returned an error response. See `http_response` for details.

      - `"connect_error"`

        The token endpoint could not be reached (DNS, TLS, or connection error).

      - `"no_refresh_token"`

        No refresh token is stored for the credential, so no exchange was attempted.

  - `status: BetaManagedAgentsCredentialValidationStatus`

    Overall verdict of the validation probe.

    - `"valid"`

      The credential successfully authenticated against its MCP server.

    - `"invalid"`

      The probe reached the MCP server and the server rejected the credential, or no access token is stored. A refresh, if one was tried, didn't recover it. Usually the end user needs to authorize again.

    - `"unknown"`

      The probe couldn't tell whether the credential works, for example because of a network error or because a refresh succeeded but the new access token wasn't tested. Validate the credential again to find out.

  - `validated_at: string`

    When the validation probe was performed.

    format: date-time

  - `vault_id: string`

    Identifier of the vault containing the credential.

### Example

```bash
curl https://api.anthropic.com/v1/vaults/$VAULT_ID/credentials/$CREDENTIAL_ID/mcp_oauth_validate \
    -X POST \
    -H 'Content-Length: 0' \
    -H 'anthropic-version: 2026-10-21' \
    -H 'anthropic-beta: managed-agents-2026-04-01' \
    -H "Authorization: Bearer $ANTHROPIC_API_KEY"
```

#### Response (200)

```json
{
  "credential_id": "vcrd_011CZkZEMt8gZan2iYPQfSkw",
  "has_refresh_token": true,
  "mcp_probe": null,
  "refresh": null,
  "status": "valid",
  "type": "vault_credential_validation",
  "validated_at": "2026-03-15T10:00:00Z",
  "vault_id": "vlt_011CZkZDLs7fYzm1hXNPeRjv"
}
```
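
A caller typically branches on the top-level `status` field of this response. The following is a minimal sketch of one way to do that; the `next_step` function and the action names it prints are hypothetical, not part of the API.

```bash
# Hypothetical helper: map a validation status to a follow-up action.
next_step() {
  case $1 in
    valid)   echo "use" ;;          # the credential authenticated against its MCP server
    invalid) echo "reauthorize" ;;  # the end user usually needs to authorize again
    unknown) echo "revalidate" ;;   # the probe was inconclusive, so validate again
    *)       echo "unrecognized status: $1" >&2; return 1 ;;
  esac
}

next_step valid  # prints "use"
```

If `jq` is available, `jq -r '.status'` reads the top-level field without confusing it with the nested `refresh.status`.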

### Example (Claude Platform on AWS)

```bash
curl https://aws-external-anthropic.$AWS_REGION.api.aws/v1/vaults/$VAULT_ID/credentials/$CREDENTIAL_ID/mcp_oauth_validate \
    -X POST \
    -H 'anthropic-version: 2026-10-21' \
    -H 'anthropic-beta: managed-agents-2026-04-01' \
    --aws-sigv4 "aws:amz:$AWS_REGION:aws-external-anthropic" \
    --user "$AWS_ACCESS_KEY_ID:$AWS_SECRET_ACCESS_KEY" \
    -H "x-amz-security-token: $AWS_SESSION_TOKEN" \
    -H "anthropic-workspace-id: $ANTHROPIC_AWS_WORKSPACE_ID"
```

### Example (Google Cloud, Anthropic managed)

```bash
curl https://claude.googleapis.com/v1/projects/$ANTHROPIC_GOOGLE_CLOUD_PROJECT/locations/global/workspaces/$ANTHROPIC_GOOGLE_CLOUD_WORKSPACE_ID/invoke/v1/vaults/$VAULT_ID/credentials/$CREDENTIAL_ID/mcp_oauth_validate \
    -X POST \
    -H 'Content-Length: 0' \
    -H 'anthropic-version: 2026-10-21' \
    -H 'anthropic-beta: managed-agents-2026-04-01' \
    -H "Authorization: Bearer $(gcloud auth application-default print-access-token)"
```

## Domain types

### Beta Managed Agents Credential

- `BetaManagedAgentsCredential object`

  A credential stored in a vault. Sensitive fields are never returned in responses.

  - `type: "vault_credential"`

  - `id: string`

    The unique ID of the credential (`vcrd_...`).

  - `archived_at: string or null`

    When the credential was archived, or `null` if it isn't archived.

    format: date-time

  - `auth: BetaManagedAgentsMCPOAuthAuthResponse or BetaManagedAgentsStaticBearerAuthResponse or BetaManagedAgentsEnvironmentVariableAuthResponse`

    Authentication configuration for this credential.

    - `BetaManagedAgentsMCPOAuthAuthResponse object`

      OAuth credential details for an MCP server.

      - `type: "mcp_oauth"`

      - `mcp_server_url: string`

        URL of the MCP server this credential authenticates against.

      - `expires_at: optional string or null`

        When the credential's access token expires, in RFC 3339 format. Absent if the expiry isn't known.

        format: date-time

      - `refresh: optional BetaManagedAgentsMCPOAuthRefreshResponse or null`

        Refresh token configuration, if the credential supports token refresh.

        - `client_id: string`

          The OAuth client ID used when refreshing the access token.

        - `token_endpoint: string`

          Token endpoint URL used to refresh the access token.

        - `token_endpoint_auth: BetaManagedAgentsTokenEndpointAuthNoneResponse or BetaManagedAgentsTokenEndpointAuthBasicResponse or BetaManagedAgentsTokenEndpointAuthPostResponse`

          - `BetaManagedAgentsTokenEndpointAuthNoneResponse object`

            Token endpoint requires no client authentication.

            - `type: "none"`

          - `BetaManagedAgentsTokenEndpointAuthBasicResponse object`

            Token endpoint uses HTTP Basic authentication with client credentials.

            - `type: "client_secret_basic"`

          - `BetaManagedAgentsTokenEndpointAuthPostResponse object`

            Token endpoint uses POST body authentication with client credentials.

            - `type: "client_secret_post"`

        - `resource: optional string or null`

          OAuth resource indicator.

        - `scope: optional string or null`

          OAuth scope for the refresh request.

    - `BetaManagedAgentsStaticBearerAuthResponse object`

      Static bearer token credential details for an MCP server.

      - `type: "static_bearer"`

      - `mcp_server_url: string`

        URL of the MCP server this credential authenticates against.

    - `BetaManagedAgentsEnvironmentVariableAuthResponse object`

      Environment variable credential details. The secret value is never returned.

      - `type: "environment_variable"`

      - `injection_location: BetaManagedAgentsInjectionLocationResponse`

        Where in the outbound request the secret value is substituted.

        - `body: boolean`

          Whether the placeholder is substituted in the request body.

        - `header: boolean`

          Whether the placeholder is substituted in request header values.

      - `networking: BetaManagedAgentsUnrestrictedCredentialNetworkingResponse or BetaManagedAgentsLimitedCredentialNetworkingResponse`

        Outbound hosts for which the secret value is substituted.

        - `BetaManagedAgentsUnrestrictedCredentialNetworkingResponse object`

          The secret is substituted on any host the session's Environment network policy permits egress to.

          - `type: "unrestricted"`

        - `BetaManagedAgentsLimitedCredentialNetworkingResponse object`

          The secret is substituted only on requests to the listed hosts.

          - `type: "limited"`

          - `allowed_hosts: array of string`

            The destination hosts of the outbound requests that the credential's secret is substituted into.

            An entry without a wildcard must match the request host exactly. A wildcard entry such as `*.example.com` matches any subdomain of `example.com` but not `example.com` itself.

      - `secret_name: string`

        Name of the environment variable.

  - `created_at: string`

    When the credential was created, in RFC 3339 format.

    format: date-time

  - `metadata: map[string]`

    Arbitrary key-value metadata attached to the credential.

  - `updated_at: string`

    When the credential was last updated, in RFC 3339 format.

    format: date-time

  - `vault_id: string`

    Identifier of the vault this credential belongs to.

  - `display_name: optional string or null`

    Human-readable name for the credential.

### Beta Managed Agents Credential Networking Params

- `BetaManagedAgentsCredentialNetworkingParams = BetaManagedAgentsUnrestrictedCredentialNetworkingParams or BetaManagedAgentsLimitedCredentialNetworkingParams`

  - `BetaManagedAgentsUnrestrictedCredentialNetworkingParams object`

    Substitute the secret on any host the session's Environment network policy permits egress to. The Environment's network policy is the only boundary on where the secret can reach.

    - `type: "unrestricted"`

  - `BetaManagedAgentsLimitedCredentialNetworkingParams object`

    Substitute the secret only on requests to the listed hosts.

    - `type: "limited"`

    - `allowed_hosts: array of string`

      The destination hosts of the outbound requests that the credential's secret is substituted into.

      Each entry is a bare hostname (`api.example.com`), an IPv4 address (`192.0.2.1`), or a `*.` wildcard (`*.example.com`). URLs, ports, paths, and IPv6 addresses aren't accepted. The list can have up to 16 entries.
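
The `allowed_hosts` rules can be checked before a request is sent. The following is a rough client-side sketch; the `check_allowed_hosts` function is hypothetical, and its pattern is an assumed approximation that may be looser or stricter than the API's own validation.

```bash
# Hypothetical pre-check for allowed_hosts entries; the API's validation is authoritative.
check_allowed_hosts() {
  if (( $# > 16 )); then
    echo "too many entries: $# (maximum 16)" >&2
    return 1
  fi
  # Assumed shape: optional "*." prefix, then dot-separated alphanumeric labels.
  # IPv4 addresses pass as numeric labels; octet ranges are not checked.
  local label='[A-Za-z0-9]([A-Za-z0-9-]*[A-Za-z0-9])?'
  local entry_re="^(\*\.)?${label}(\.${label})*\$"
  local entry
  for entry in "$@"; do
    # URLs, ports, paths, and IPv6 addresses fail because ":" and "/" are not allowed.
    if [[ ! $entry =~ $entry_re ]]; then
      echo "invalid entry: $entry" >&2
      return 1
    fi
  done
}

check_allowed_hosts api.example.com 192.0.2.1 '*.example.com' && echo "ok"  # prints "ok"
```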

### Beta Managed Agents Credential Validation

- `BetaManagedAgentsCredentialValidation object`

  Result of live-probing a credential against its configured MCP server.

  - `type: "vault_credential_validation"`

  - `credential_id: string`

    Unique identifier of the credential that was validated.

  - `has_refresh_token: boolean`

    Whether the credential has a refresh token configured.

  - `mcp_probe: BetaManagedAgentsMCPProbe or null`

    Details of the MCP probe step that failed, or `null` if the probe succeeded or there was no access token to test.

    - `http_response: BetaManagedAgentsRefreshHTTPResponse or null`

      The HTTP error response from the MCP server, or `null` if the MCP server didn't return one for the failing step, for example after a timeout or a DNS or TLS failure.

      - `body: string`

        Response body, with sensitive values scrubbed. May be truncated.

      - `body_truncated: boolean`

        Whether `body` was truncated.

      - `content_type: string`

        Value of the `Content-Type` response header.

      - `status_code: number`

        HTTP status code.

        format: int32

    - `method: string`

      The MCP method that failed (for example, `initialize` or `tools/list`).

  - `refresh: BetaManagedAgentsRefreshObject or null`

    Details of the refresh-token exchange attempted after a 401 response, or `null` if no refresh was attempted.

    - `http_response: BetaManagedAgentsRefreshHTTPResponse or null`

      The captured HTTP error response from the token endpoint. Populated only when `status` is `failed`.

    - `status: "succeeded" or "failed" or "connect_error" or "no_refresh_token"`

      Outcome of the refresh attempt.

      - `"succeeded"`

        The token endpoint returned a new access token.

      - `"failed"`

        The token endpoint returned an error response. See `http_response` for details.

      - `"connect_error"`

        The token endpoint could not be reached (DNS, TLS, or connection error).

      - `"no_refresh_token"`

        No refresh token is stored for the credential, so no exchange was attempted.

  - `status: BetaManagedAgentsCredentialValidationStatus`

    Overall verdict of the validation probe.

    - `"valid"`

      The credential successfully authenticated against its MCP server.

    - `"invalid"`

      The probe reached the MCP server and the server rejected the credential, or no access token is stored. A refresh, if one was tried, didn't recover it. Usually the end user needs to authorize again.

    - `"unknown"`

      The probe couldn't tell whether the credential works, for example because of a network error or because a refresh succeeded but the new access token wasn't tested. Validate the credential again to find out.

  - `validated_at: string`

    When the validation probe was performed.

    format: date-time

  - `vault_id: string`

    Identifier of the vault containing the credential.
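
The `refresh` object helps explain why a credential did or didn't recover after a 401 response. The following is a minimal sketch that summarizes it for a log line; the `describe_refresh` function is hypothetical, and it assumes the caller passes `refresh.status`, or `null` when `refresh` is `null`.

```bash
# Hypothetical helper: summarize refresh.status (assumed to be "null" when refresh is null).
describe_refresh() {
  case ${1:-null} in
    null)             echo "no refresh was attempted" ;;
    succeeded)        echo "token endpoint returned a new access token" ;;
    failed)           echo "token endpoint returned an error; see refresh.http_response" ;;
    connect_error)    echo "token endpoint could not be reached" ;;
    no_refresh_token) echo "no refresh token is stored" ;;
    *)                echo "unrecognized refresh status: $1" >&2; return 1 ;;
  esac
}

describe_refresh connect_error  # prints "token endpoint could not be reached"
```

With `jq`, `jq -r '.refresh.status'` prints `null` when `refresh` is `null`, which matches the first branch.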

### Beta Managed Agents Credential Validation Status

- `BetaManagedAgentsCredentialValidationStatus = "valid" or "invalid" or "unknown"`

  Overall verdict of a credential validation probe.

  - `"valid"`

    The credential successfully authenticated against its MCP server.

  - `"invalid"`

    The probe reached the MCP server and the server rejected the credential, or no access token is stored. A refresh, if one was tried, didn't recover it. Usually the end user needs to authorize again.

  - `"unknown"`

    The probe couldn't tell whether the credential works, for example because of a network error or because a refresh succeeded but the new access token wasn't tested. Validate the credential again to find out.
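
Since `unknown` is resolved by validating again, a caller might retry a bounded number of times. The following is a minimal sketch using exponential backoff; the `validate_until_known` function, the attempt limit, and the delays are assumptions rather than API recommendations. It expects a command that prints one validation status.

```bash
# Hypothetical helper: rerun a status-printing command until the status is not "unknown".
validate_until_known() {
  local max_attempts=$1
  shift
  local attempt status delay=1  # assumed initial delay, in seconds
  for (( attempt = 1; attempt <= max_attempts; attempt++ )); do
    status=$("$@") || return 1
    if [[ $status != unknown ]]; then
      echo "$status"
      return 0
    fi
    # Wait before the next attempt, doubling the delay each time.
    if (( attempt < max_attempts )); then
      sleep "$delay"
      delay=$(( delay * 2 ))
    fi
  done
  echo unknown  # still inconclusive after every attempt
}

validate_until_known 3 echo valid  # prints "valid"
```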

### Beta Managed Agents Deleted Credential

- `BetaManagedAgentsDeletedCredential object`

  Confirmation of a deleted credential.

  - `type: "vault_credential_deleted"`

  - `vault_credential_id: string`

    The unique ID of the deleted credential (`vcrd_...`).

  - `id: string`

    **Deprecated**: Use `vault_credential_id` instead; `id` always has the same value.

    The unique ID of the deleted credential (`vcrd_...`).

### Beta Managed Agents Environment Variable Auth Response

- `BetaManagedAgentsEnvironmentVariableAuthResponse object`

  Environment variable credential details. The secret value is never returned.

  - `type: "environment_variable"`

  - `injection_location: BetaManagedAgentsInjectionLocationResponse`

    Where in the outbound request the secret value is substituted.

    - `body: boolean`

      Whether the placeholder is substituted in the request body.

    - `header: boolean`

      Whether the placeholder is substituted in request header values.

  - `networking: BetaManagedAgentsUnrestrictedCredentialNetworkingResponse or BetaManagedAgentsLimitedCredentialNetworkingResponse`

    Outbound hosts for which the secret value is substituted.

    - `BetaManagedAgentsUnrestrictedCredentialNetworkingResponse object`

      The secret is substituted on any host the session's Environment network policy permits egress to.

      - `type: "unrestricted"`

    - `BetaManagedAgentsLimitedCredentialNetworkingResponse object`

      The secret is substituted only on requests to the listed hosts.

      - `type: "limited"`

      - `allowed_hosts: array of string`

        The destination hosts of the outbound requests that the credential's secret is substituted into.

        An entry without a wildcard must match the request host exactly. A wildcard entry such as `*.example.com` matches any subdomain of `example.com` but not `example.com` itself.

  - `secret_name: string`

    Name of the environment variable.

### Beta Managed Agents Environment Variable Create Params

- `BetaManagedAgentsEnvironmentVariableCreateParams object`

  Parameters for creating an environment variable credential.

  - `type: "environment_variable"`

  - `networking: BetaManagedAgentsCredentialNetworkingParams`

    Outbound hosts for which the secret value is substituted.

    - `BetaManagedAgentsUnrestrictedCredentialNetworkingParams object`

      Substitute the secret on any host the session's Environment network policy permits egress to. The Environment's network policy is the only boundary on where the secret can reach.

      - `type: "unrestricted"`

    - `BetaManagedAgentsLimitedCredentialNetworkingParams object`

      Substitute the secret only on requests to the listed hosts.

      - `type: "limited"`

      - `allowed_hosts: array of string`

        The destination hosts of the outbound requests that the credential's secret is substituted into.

        Each entry is a bare hostname (`api.example.com`), an IPv4 address (`192.0.2.1`), or a `*.` wildcard (`*.example.com`). URLs, ports, paths, and IPv6 addresses aren't accepted. The list can have up to 16 entries.

  - `secret_name: string`

    Name of the environment variable. Immutable after creation.

    minLength: 1, maxLength: 255, pattern: `^[A-Z_][A-Z0-9_]*$`

  - `secret_value: string`

    The secret to substitute into the agent's outbound requests. It's write-only and never returned in responses.

    minLength: 1, maxLength: 4096, pattern: `^[^\x00-\x1f\x7f]*$`

  - `injection_location: optional BetaManagedAgentsInjectionLocationParams`

    Where in the outbound request the secret value may be substituted.

    - `body: optional boolean`

      Substitute when the placeholder appears in the request body.

    - `header: optional boolean`

      Substitute when the placeholder appears in a request header value.
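
The following minimal sketch prints one possible params object that limits the secret to header values on a single host, after checking `secret_name` against its documented constraints. The `env_var_params` function, the variable name, the secret value, and the host are hypothetical placeholders.

```bash
# Hypothetical helper: print environment variable create params for a given secret_name.
env_var_params() {
  local LC_ALL=C  # make A-Z match ASCII uppercase letters only
  local secret_name=$1 name_re='^[A-Z_][A-Z0-9_]*$'
  if [[ ! $secret_name =~ $name_re ]] || (( ${#secret_name} > 255 )); then
    echo "invalid secret_name: $secret_name" >&2
    return 1
  fi
  # The pattern excludes quotes and backslashes, so the name needs no JSON escaping.
  # The secret value and host below are placeholders.
  cat <<EOF
{
  "type": "environment_variable",
  "secret_name": "$secret_name",
  "secret_value": "placeholder-secret",
  "networking": {"type": "limited", "allowed_hosts": ["api.example.com"]},
  "injection_location": {"header": true, "body": false}
}
EOF
}

env_var_params EXAMPLE_API_TOKEN
```

A real secret can contain quotes or backslashes, so it should be inserted with a JSON-aware tool rather than by string interpolation.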

### Beta Managed Agents Environment Variable Update Params

- `BetaManagedAgentsEnvironmentVariableUpdateParams object`

  Parameters for updating an environment variable credential. `secret_name` is immutable.

  - `type: "environment_variable"`

  - `injection_location: optional BetaManagedAgentsInjectionLocationUpdateParams`

    The injection locations to change. A location you leave out keeps its current setting.

    - `body: optional boolean`

      Substitute when the placeholder appears in the request body.

    - `header: optional boolean`

      Substitute when the placeholder appears in a request header value.

  - `networking: optional BetaManagedAgentsCredentialNetworkingParams or null`

    The new networking scope, which replaces the stored one as a whole.

    - `BetaManagedAgentsUnrestrictedCredentialNetworkingParams object`

      Substitute the secret on any host the session's Environment network policy permits egress to. The Environment's network policy is the only boundary on where the secret can reach.

      - `type: "unrestricted"`

    - `BetaManagedAgentsLimitedCredentialNetworkingParams object`

      Substitute the secret only on requests to the listed hosts.

      - `type: "limited"`

      - `allowed_hosts: array of string`

        The destination hosts of the outbound requests that the credential's secret is substituted into.

        Each entry is a bare hostname (`api.example.com`), an IPv4 address (`192.0.2.1`), or a `*.` wildcard (`*.example.com`). URLs, ports, paths, and IPv6 addresses aren't accepted. The list can have up to 16 entries.

  - `secret_value: optional string or null`

    The new secret value to replace the stored one.

    minLength: 1, maxLength: 4096, pattern: `^[^\x00-\x1f\x7f]*$`
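
Because `networking` replaces the stored scope as a whole, adding a host means sending the existing hosts along with the new one. The following is a minimal sketch; the `networking_update` function and the hostnames are hypothetical.

```bash
# Hypothetical helper: print update params containing the complete host list.
networking_update() {
  (( $# > 0 )) || { echo "expected at least one host" >&2; return 1; }
  local hosts
  # Quote each host; valid entries contain no characters that need JSON escaping.
  hosts=$(printf '"%s", ' "$@")
  cat <<EOF
{
  "type": "environment_variable",
  "networking": {"type": "limited", "allowed_hosts": [${hosts%, }]}
}
EOF
}

# Assumed scenario: api.example.com is already stored and uploads.example.com is new.
networking_update api.example.com uploads.example.com
```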

### Beta Managed Agents Injection Location Params

- `BetaManagedAgentsInjectionLocationParams object`

  Where in the outbound request the secret value may be substituted.

  - `body: optional boolean`

    Substitute when the placeholder appears in the request body.

  - `header: optional boolean`

    Substitute when the placeholder appears in a request header value.

### Beta Managed Agents Injection Location Response

- `BetaManagedAgentsInjectionLocationResponse object`

  Where in the outbound request the secret value is substituted.

  - `body: boolean`

    Whether the placeholder is substituted in the request body.

  - `header: boolean`

    Whether the placeholder is substituted in request header values.

### Beta Managed Agents Injection Location Update Params

- `BetaManagedAgentsInjectionLocationUpdateParams object`

  Changes which parts of an outbound request the secret is substituted into. A location you leave out keeps its current setting.

  After the change, at least one location must be enabled.

  See [Authenticate with vaults](https://platform.claude.com/docs/en/managed-agents/vaults?sdk=http#add-a-credential) to learn more about injection locations.

  - `body: optional boolean`

    Substitute when the placeholder appears in the request body.

  - `header: optional boolean`

    Substitute when the placeholder appears in a request header value.
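
The update rules for this object can be modeled as a merge followed by a check. The following is a minimal sketch of the described behavior, not the API's implementation; the `merge_injection_location` function is hypothetical and uses an empty argument to stand for an omitted field.

```bash
# Hypothetical model of the update rules.
# Arguments: current body, current header, new body, new header (empty means omitted).
merge_injection_location() {
  # An omitted location keeps its current setting.
  local body=${3:-$1} header=${4:-$2}
  # At least one location must be enabled after the change.
  if [[ $body != true && $header != true ]]; then
    echo "at least one location must be enabled" >&2
    return 1
  fi
  printf '{"body": %s, "header": %s}\n' "$body" "$header"
}

# Enable body substitution and leave header unchanged.
merge_injection_location false true true ""  # prints {"body": true, "header": true}
```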

### Beta Managed Agents Limited Credential Networking Params

- `BetaManagedAgentsLimitedCredentialNetworkingParams object`

  Substitute the secret only on requests to the listed hosts.

  - `type: "limited"`

  - `allowed_hosts: array of string`

    The destination hosts of the outbound requests that the credential's secret is substituted into.

    Each entry is a bare hostname (`api.example.com`), an IPv4 address (`192.0.2.1`), or a `*.` wildcard (`*.example.com`). URLs, ports, paths, and IPv6 addresses aren't accepted. The list can have up to 16 entries.

### Beta Managed Agents Limited Credential Networking Response

- `BetaManagedAgentsLimitedCredentialNetworkingResponse object`

  The secret is substituted only on requests to the listed hosts.

  - `type: "limited"`

  - `allowed_hosts: array of string`

    The destination hosts of the outbound requests that the credential's secret is substituted into.

    An entry without a wildcard must match the request host exactly. A wildcard entry such as `*.example.com` matches any subdomain of `example.com` but not `example.com` itself.
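
The matching rule can be sketched as follows. The `host_allowed` function is hypothetical, and it assumes that hosts are already lowercase and that a wildcard also covers nested subdomains such as `a.b.example.com`.

```bash
# Hypothetical model of allowed_hosts matching. Arguments: host, then the entries.
host_allowed() {
  local host=$1 entry
  shift
  for entry in "$@"; do
    if [[ $entry == '*.'* ]]; then
      # Drop the "*" and require at least one character before the remaining suffix.
      # Assumption: nested subdomains match too.
      if [[ $host == ?*"${entry:1}" ]]; then
        return 0
      fi
    elif [[ $host == "$entry" ]]; then
      return 0  # entries without a wildcard must match exactly
    fi
  done
  return 1
}

host_allowed api.example.com '*.example.com' && echo "match"  # prints "match"
host_allowed example.com '*.example.com' || echo "no match"   # prints "no match"
```

To cover both a domain and its subdomains, list `example.com` and `*.example.com` as separate entries.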

### Beta Managed Agents MCP OAuth Auth Response

- `BetaManagedAgentsMCPOAuthAuthResponse object`

  OAuth credential details for an MCP server.

  - `type: "mcp_oauth"`

  - `mcp_server_url: string`

    URL of the MCP server this credential authenticates against.

  - `expires_at: optional string or null`

    When the credential's access token expires, in RFC 3339 format. Absent if the expiry isn't known.

    format: date-time

  - `refresh: optional BetaManagedAgentsMCPOAuthRefreshResponse or null`

    Refresh token configuration, if the credential supports token refresh.

    - `client_id: string`

      The OAuth client ID used when refreshing the access token.

    - `token_endpoint: string`

      Token endpoint URL used to refresh the access token.

    - `token_endpoint_auth: BetaManagedAgentsTokenEndpointAuthNoneResponse or BetaManagedAgentsTokenEndpointAuthBasicResponse or BetaManagedAgentsTokenEndpointAuthPostResponse`

      - `BetaManagedAgentsTokenEndpointAuthNoneResponse object`

        Token endpoint requires no client authentication.

        - `type: "none"`

      - `BetaManagedAgentsTokenEndpointAuthBasicResponse object`

        Token endpoint uses HTTP Basic authentication with client credentials.

        - `type: "client_secret_basic"`

      - `BetaManagedAgentsTokenEndpointAuthPostResponse object`

        Token endpoint uses POST body authentication with client credentials.

        - `type: "client_secret_post"`

    - `resource: optional string or null`

      OAuth resource indicator.

    - `scope: optional string or null`

      OAuth scope for the refresh request.
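
Because `expires_at` can be missing, code that reads it has three cases to handle rather than two. The following is a minimal sketch; the `token_state` function and the labels it prints are hypothetical, and it assumes GNU `date` for parsing the timestamp.

```bash
# Hypothetical helper: classify an expires_at value as unknown, expired, or current.
token_state() {
  local expires_at=${1:-} expiry
  # A missing or null value means the expiry isn't known.
  if [[ -z $expires_at || $expires_at == null ]]; then
    echo "unknown"
    return 0
  fi
  # Assumes GNU date, whose -d option parses RFC 3339 timestamps.
  expiry=$(date -d "$expires_at" +%s) || return 1
  if (( expiry <= $(date +%s) )); then
    echo "expired"
  else
    echo "current"
  fi
}

token_state 2000-01-01T00:00:00Z  # prints "expired"
```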

### Beta Managed Agents MCP OAuth Create Params

- `BetaManagedAgentsMCPOAuthCreateParams object`

  Parameters for creating an MCP OAuth credential.

  - `type: "mcp_oauth"`

  - `access_token: string`

    The OAuth access token to send to the MCP server.

    minLength: 1, maxLength: 8192, pattern: `^[^\x00-\x1f\x7f]*$`

  - `mcp_server_url: string`

    URL of the MCP server this credential authenticates against.

    minLength: 1, maxLength: 2047

  - `expires_at: optional string or null`

    When `access_token` expires, in RFC 3339 format.

    Must be in the future.

    format: date-time

  - `refresh: optional BetaManagedAgentsMCPOAuthRefreshParams or null`

    Refresh token configuration, if the credential supports token refresh.

    - `client_id: string`

      The OAuth client ID to use when refreshing the access token. It can't be changed after the credential is created.

      minLength: 1, maxLength: 1024

    - `refresh_token: string`

      The OAuth refresh token that the API uses to get a new access token when the current one expires.

      minLength: 1, maxLength: 8192

    - `token_endpoint: string`

      Token endpoint URL used to refresh the access token.

      minLength: 1, maxLength: 2047

    - `token_endpoint_auth: BetaManagedAgentsTokenEndpointAuthNoneParam or BetaManagedAgentsTokenEndpointAuthBasicParam or BetaManagedAgentsTokenEndpointAuthPostParam`

      - `BetaManagedAgentsTokenEndpointAuthNoneParam object`

        Token endpoint requires no client authentication.

        - `type: "none"`

      - `BetaManagedAgentsTokenEndpointAuthBasicParam object`

        Token endpoint uses HTTP Basic authentication with client credentials.

        - `type: "client_secret_basic"`

        - `client_secret: string`

          The OAuth client secret, sent to `token_endpoint` with HTTP Basic authentication.

          minLength: 1, maxLength: 512

      - `BetaManagedAgentsTokenEndpointAuthPostParam object`

        Token endpoint uses POST body authentication with client credentials.

        - `type: "client_secret_post"`

        - `client_secret: string`

          The OAuth client secret, sent to `token_endpoint` in the POST body.

          minLength: 1, maxLength: 512

    - `resource: optional string or null`

      OAuth resource indicator.

      minLength: 1, maxLength: 2047

    - `scope: optional string or null`

      OAuth scope for the refresh request.

      minLength: 1, maxLength: 8192
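
OAuth token responses commonly report a lifetime in seconds, while `expires_at` takes an absolute timestamp. The following minimal sketch converts one to the other and prints a params object with refresh support. The `mcp_oauth_params` function, the tokens, the client values, and the token endpoint URL are hypothetical placeholders, and it assumes GNU `date`.

```bash
# Hypothetical helper: print MCP OAuth create params for a token valid for N more seconds.
mcp_oauth_params() {
  local expires_in=$1 expires_at
  # expires_at must be in the future, so the lifetime must be positive.
  (( expires_in > 0 )) || { echo "lifetime must be positive" >&2; return 1; }
  # Assumes GNU date, which accepts "@<epoch seconds>" with -d.
  expires_at=$(date -u -d "@$(( $(date +%s) + expires_in ))" +%Y-%m-%dT%H:%M:%SZ)
  # Tokens, client values, and the token endpoint below are placeholders.
  cat <<EOF
{
  "type": "mcp_oauth",
  "access_token": "placeholder-access-token",
  "mcp_server_url": "https://example-server.modelcontextprotocol.io/sse",
  "expires_at": "$expires_at",
  "refresh": {
    "client_id": "placeholder-client-id",
    "refresh_token": "placeholder-refresh-token",
    "token_endpoint": "https://auth.example.com/oauth/token",
    "token_endpoint_auth": {
      "type": "client_secret_basic",
      "client_secret": "placeholder-client-secret"
    }
  }
}
EOF
}

mcp_oauth_params 3600
```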

### Beta Managed Agents MCP OAuth Refresh Params

- `BetaManagedAgentsMCPOAuthRefreshParams object`

  OAuth refresh token parameters for creating a credential with refresh support.

  - `client_id: string`

    The OAuth client ID to use when refreshing the access token. It can't be changed after the credential is created.

    minLength: 1, maxLength: 1024

  - `refresh_token: string`

    The OAuth refresh token that the API uses to get a new access token when the current one expires.

    minLength: 1, maxLength: 8192

  - `token_endpoint: string`

    Token endpoint URL used to refresh the access token.

    minLength: 1, maxLength: 2047

  - `token_endpoint_auth: BetaManagedAgentsTokenEndpointAuthNoneParam or BetaManagedAgentsTokenEndpointAuthBasicParam or BetaManagedAgentsTokenEndpointAuthPostParam`

    - `BetaManagedAgentsTokenEndpointAuthNoneParam object`

      Token endpoint requires no client authentication.

      - `type: "none"`

    - `BetaManagedAgentsTokenEndpointAuthBasicParam object`

      Token endpoint uses HTTP Basic authentication with client credentials.

      - `type: "client_secret_basic"`

      - `client_secret: string`

        The OAuth client secret, sent to `token_endpoint` with HTTP Basic authentication.

        minLength: 1, maxLength: 512

    - `BetaManagedAgentsTokenEndpointAuthPostParam object`

      Token endpoint uses POST body authentication with client credentials.

      - `type: "client_secret_post"`

      - `client_secret: string`

        The OAuth client secret, sent to `token_endpoint` in the POST body.

        minLength: 1, maxLength: 512

  - `resource: optional string or null`

    OAuth resource indicator.

    minLength: 1, maxLength: 2047

  - `scope: optional string or null`

    OAuth scope for the refresh request.

    minLength: 1, maxLength: 8192
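
The three `token_endpoint_auth` types differ in how the client identifies itself to the token endpoint. The following sketch shows a generic OAuth 2.0 refresh request for each type; it follows RFC 6749 conventions and is not the request the API itself sends. The `refresh_request` function and its environment variables are hypothetical, and it assumes the client ID and secret need no extra encoding for HTTP Basic authentication.

```bash
# Hypothetical helper: send a generic OAuth 2.0 refresh request.
# Assumes TOKEN_ENDPOINT, REFRESH_TOKEN, CLIENT_ID, and CLIENT_SECRET are set.
refresh_request() {
  local args=(-d 'grant_type=refresh_token' --data-urlencode "refresh_token=$REFRESH_TOKEN")
  case $1 in
    none)
      # No client secret: the client only identifies itself.
      args+=(--data-urlencode "client_id=$CLIENT_ID") ;;
    client_secret_basic)
      # Client credentials go in an HTTP Basic Authorization header.
      args+=(--user "$CLIENT_ID:$CLIENT_SECRET") ;;
    client_secret_post)
      # Client credentials go in the POST body.
      args+=(--data-urlencode "client_id=$CLIENT_ID" --data-urlencode "client_secret=$CLIENT_SECRET") ;;
    *)
      echo "unrecognized type: $1" >&2
      return 1 ;;
  esac
  curl "$TOKEN_ENDPOINT" "${args[@]}"
}
```

Running a request like this against your provider can help confirm which type it accepts. Some providers rotate refresh tokens on use, so store the newest one.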

### Beta Managed Agents MCP OAuth Refresh Response

- `BetaManagedAgentsMCPOAuthRefreshResponse object`

  OAuth refresh token configuration returned in credential responses.

  - `client_id: string`

    The OAuth client ID used when refreshing the access token.

  - `token_endpoint: string`

    Token endpoint URL used to refresh the access token.

  - `token_endpoint_auth: BetaManagedAgentsTokenEndpointAuthNoneResponse or BetaManagedAgentsTokenEndpointAuthBasicResponse or BetaManagedAgentsTokenEndpointAuthPostResponse`

    - `BetaManagedAgentsTokenEndpointAuthNoneResponse object`

      Token endpoint requires no client authentication.

      - `type: "none"`

    - `BetaManagedAgentsTokenEndpointAuthBasicResponse object`

      Token endpoint uses HTTP Basic authentication with client credentials.

      - `type: "client_secret_basic"`

    - `BetaManagedAgentsTokenEndpointAuthPostResponse object`

      Token endpoint uses POST body authentication with client credentials.

      - `type: "client_secret_post"`

  - `resource: optional string or null`

    OAuth resource indicator.

  - `scope: optional string or null`

    OAuth scope for the refresh request.

### Beta Managed Agents MCP OAuth Refresh Update Params

- `BetaManagedAgentsMCPOAuthRefreshUpdateParams object`

  Parameters for updating OAuth refresh token configuration.

  - `refresh_token: optional string or null`

    The new OAuth refresh token to replace the stored one.

    minLength: 1, maxLength: 8192

  - `scope: optional string or null`

    The new OAuth scope for refresh requests. Send an empty string to clear the stored scope.

    maxLength: 8192

  - `token_endpoint_auth: optional BetaManagedAgentsTokenEndpointAuthBasicUpdateParam or BetaManagedAgentsTokenEndpointAuthPostUpdateParam`

    - `BetaManagedAgentsTokenEndpointAuthBasicUpdateParam object`

      Updated HTTP Basic authentication parameters for the token endpoint.

      - `type: "client_secret_basic"`

      - `client_secret: optional string or null`

        A new OAuth client secret to replace the stored one.

        The credential must already use `client_secret_basic` or `client_secret_post`. Only the secret changes: the credential keeps its current `token_endpoint_auth` type, even if you send the other `type` with this secret.

        minLength: 1, maxLength: 512

    - `BetaManagedAgentsTokenEndpointAuthPostUpdateParam object`

      Updated POST body authentication parameters for the token endpoint.

      - `type: "client_secret_post"`

      - `client_secret: optional string or null`

        A new OAuth client secret to replace the stored one.

        The credential must already use `client_secret_basic` or `client_secret_post`. Only the secret changes: the credential keeps its current `token_endpoint_auth` type, even if you send the other `type` with this secret.

        minLength: 1, maxLength: 512
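
An empty `scope` string clears the stored scope, so a client has to distinguish "clear it" from "don't send it". A minimal sketch of building these parameters; the `refresh_update` helper and the sample values are hypothetical.

```python
from typing import Optional


def refresh_update(
    refresh_token: Optional[str] = None,
    scope: Optional[str] = None,
) -> dict:
    """Hypothetical helper: build refresh update parameters."""
    params = {}
    if refresh_token is not None:
        if not 1 <= len(refresh_token) <= 8192:
            raise ValueError("refresh_token must be 1 to 8192 characters")
        params["refresh_token"] = refresh_token
    # Compare with None rather than testing truthiness, so "" is still sent.
    if scope is not None:
        if len(scope) > 8192:
            raise ValueError("scope must be at most 8192 characters")
        params["scope"] = scope
    return params


rotate_only = refresh_update(refresh_token="new-refresh-token")
clear_scope = refresh_update(scope="")
print(rotate_only)  # {'refresh_token': 'new-refresh-token'}
print(clear_scope)  # {'scope': ''}
```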

### Beta Managed Agents MCP OAuth Update Params

- `BetaManagedAgentsMCPOAuthUpdateParams object`

  Parameters for updating an MCP OAuth credential. The `mcp_server_url` is immutable.

  - `type: "mcp_oauth"`

  - `access_token: optional string or null`

    The new OAuth access token to replace the stored one.

    minLength: 1, maxLength: 8192, pattern: `^[^\x00-\x1f\x7f]*$`

  - `expires_at: optional string or null`

    When the credential's access token expires, as an RFC 3339 timestamp. Leave it out to keep the stored expiry.

    If you send a new `access_token`, send its `expires_at` too; otherwise the new token keeps the old expiry.

    Must be in the future.

    format: date-time

  - `refresh: optional BetaManagedAgentsMCPOAuthRefreshUpdateParams or null`

    Updated refresh token configuration.

    - `refresh_token: optional string or null`

      The new OAuth refresh token to replace the stored one.

      minLength: 1, maxLength: 8192

    - `scope: optional string or null`

      The new OAuth scope for refresh requests. Send an empty string to clear the stored scope.

      maxLength: 8192

    - `token_endpoint_auth: optional BetaManagedAgentsTokenEndpointAuthBasicUpdateParam or BetaManagedAgentsTokenEndpointAuthPostUpdateParam`

      - `BetaManagedAgentsTokenEndpointAuthBasicUpdateParam object`

        Updated HTTP Basic authentication parameters for the token endpoint.

        - `type: "client_secret_basic"`

        - `client_secret: optional string or null`

          A new OAuth client secret to replace the stored one.

          The credential must already use `client_secret_basic` or `client_secret_post`. Only the secret changes: the credential keeps its current `token_endpoint_auth` type, even if you send the other `type` with this secret.

          minLength: 1, maxLength: 512

      - `BetaManagedAgentsTokenEndpointAuthPostUpdateParam object`

        Updated POST body authentication parameters for the token endpoint.

        - `type: "client_secret_post"`

        - `client_secret: optional string or null`

          A new OAuth client secret to replace the stored one.

          The credential must already use `client_secret_basic` or `client_secret_post`. Only the secret changes: the credential keeps its current `token_endpoint_auth` type, even if you send the other `type` with this secret.

          minLength: 1, maxLength: 512
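
Because a new `access_token` sent alone keeps the old expiry, it helps to always build the two fields together. A minimal sketch, assuming you know the token's lifetime in seconds (for example, from an OAuth `expires_in` value); the `oauth_token_update` helper and the sample values are hypothetical.

```python
from datetime import datetime, timedelta, timezone


def oauth_token_update(access_token: str, lifetime_seconds: int, now: datetime) -> dict:
    """Hypothetical helper: pair a new access token with its expiry."""
    # Assumption: `now` is timezone-aware and the lifetime is known in seconds.
    if lifetime_seconds <= 0:
        raise ValueError("expires_at must be in the future")
    expires_at = now.astimezone(timezone.utc) + timedelta(seconds=lifetime_seconds)
    return {
        "type": "mcp_oauth",
        "access_token": access_token,
        # RFC 3339 timestamp in UTC, with the offset written as "Z".
        "expires_at": expires_at.isoformat(timespec="seconds").replace("+00:00", "Z"),
    }


# A fixed time keeps the example repeatable; use datetime.now(timezone.utc) in practice.
update = oauth_token_update(
    "new-access-token", 3600, datetime(2030, 1, 1, tzinfo=timezone.utc)
)
print(update["expires_at"])  # 2030-01-01T01:00:00Z
```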

### Beta Managed Agents MCP Probe

- `BetaManagedAgentsMCPProbe object`

  The failing step of an MCP validation probe.

  - `http_response: BetaManagedAgentsRefreshHTTPResponse or null`

    The HTTP error response from the MCP server, or `null` if the MCP server didn't return one for the failing step, for example after a timeout or a DNS or TLS failure.

    - `body: string`

      Response body, with sensitive values scrubbed. May be truncated; check `body_truncated`.

    - `body_truncated: boolean`

      Whether `body` was truncated.

    - `content_type: string`

      Value of the `Content-Type` response header.

    - `status_code: number`

      HTTP status code.

      format: int32

  - `method: string`

    The MCP method that failed (for example, `initialize` or `tools/list`).
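
A `null` `http_response` separates "the server returned no HTTP error response for the failing step" from "the server answered with an HTTP error". A minimal sketch of reporting both cases, assuming the probe has been parsed into a dictionary; the `describe_probe` helper, its messages, and the sample values are hypothetical.

```python
def describe_probe(probe: dict) -> str:
    """Hypothetical helper: turn a failed probe into a short message."""
    response = probe["http_response"]
    if response is None:
        # No HTTP error response was returned, for example after a timeout or a DNS or TLS failure.
        return f'{probe["method"]} failed: no HTTP error response'
    return f'{probe["method"]} failed: HTTP {response["status_code"]}'


# Placeholder probes for illustration only.
unreachable = describe_probe({"method": "initialize", "http_response": None})
rejected = describe_probe({
    "method": "tools/list",
    "http_response": {
        "body": "unauthorized",
        "body_truncated": False,
        "content_type": "text/plain",
        "status_code": 401,
    },
})
print(unreachable)  # initialize failed: no HTTP error response
print(rejected)  # tools/list failed: HTTP 401
```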

### Beta Managed Agents Refresh HTTP Response

- `BetaManagedAgentsRefreshHTTPResponse object`

  An HTTP response captured during a credential validation probe.

  - `body: string`

    Response body, with sensitive values scrubbed. May be truncated; check `body_truncated`.

  - `body_truncated: boolean`

    Whether `body` was truncated.

  - `content_type: string`

    Value of the `Content-Type` response header.

  - `status_code: number`

    HTTP status code.

    format: int32
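
Since `body` can be truncated, it may not parse even when `content_type` says JSON. A minimal sketch of parsing it defensively, assuming only complete `application/json` bodies are worth decoding; the `parse_json_body` helper and the sample values are hypothetical.

```python
import json
from typing import Any, Optional


def parse_json_body(response: dict) -> Optional[Any]:
    """Hypothetical helper: return the decoded body, or None if it can't be decoded."""
    # Drop parameters such as "; charset=utf-8" and normalize case.
    media_type = response["content_type"].split(";")[0].strip().lower()
    # Assumption: only complete application/json bodies are decoded.
    if response["body_truncated"] or media_type != "application/json":
        return None
    try:
        return json.loads(response["body"])
    except json.JSONDecodeError:
        return None


# Placeholder response for illustration only.
parsed = parse_json_body({
    "body": '{"error": "invalid_grant"}',
    "body_truncated": False,
    "content_type": "application/json; charset=utf-8",
    "status_code": 400,
})
print(parsed)  # {'error': 'invalid_grant'}
```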

### Beta Managed Agents Refresh Object

- `BetaManagedAgentsRefreshObject object`

  Outcome of a refresh-token exchange attempted during credential validation.

  - `http_response: BetaManagedAgentsRefreshHTTPResponse or null`

    The captured HTTP error response from the token endpoint. Populated only when `status` is `failed`.

    - `body: string`

      Response body, with sensitive values scrubbed. May be truncated; check `body_truncated`.

    - `body_truncated: boolean`

      Whether `body` was truncated.

    - `content_type: string`

      Value of the `Content-Type` response header.

    - `status_code: number`

      HTTP status code.

      format: int32

  - `status: "succeeded" or "failed" or "connect_error" or "no_refresh_token"`

    Outcome of the refresh attempt.

    - `"succeeded"`

      The token endpoint returned a new access token.

    - `"failed"`

      The token endpoint returned an error response. See `http_response` for details.

    - `"connect_error"`

      The token endpoint could not be reached (DNS, TLS, or connection error).

    - `"no_refresh_token"`

      No refresh token is stored for the credential, so no exchange was attempted.
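
The four statuses can be handled as a simple branch, reading `http_response` only when `status` is `failed`. A minimal sketch, assuming the object has been parsed into a dictionary; the `describe_refresh_outcome` helper and its messages are hypothetical.

```python
def describe_refresh_outcome(refresh: dict) -> str:
    """Hypothetical helper: map a refresh outcome to a short message."""
    status = refresh["status"]
    if status == "succeeded":
        return "new access token issued"
    if status == "failed":
        # The field is nullable, so guard against a missing response anyway.
        response = refresh["http_response"]
        if response is None:
            return "token endpoint returned an error"
        return f'token endpoint returned HTTP {response["status_code"]}'
    if status == "connect_error":
        return "token endpoint unreachable"
    if status == "no_refresh_token":
        return "no refresh token stored, exchange not attempted"
    raise ValueError(f"unknown status: {status}")


message = describe_refresh_outcome({"status": "connect_error", "http_response": None})
print(message)  # token endpoint unreachable
```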

### Beta Managed Agents Static Bearer Auth Response

- `BetaManagedAgentsStaticBearerAuthResponse object`

  Static bearer token credential details for an MCP server.

  - `type: "static_bearer"`

  - `mcp_server_url: string`

    URL of the MCP server this credential authenticates against.

### Beta Managed Agents Static Bearer Create Params

- `BetaManagedAgentsStaticBearerCreateParams object`

  Parameters for creating a static bearer token credential.

  - `type: "static_bearer"`

  - `token: string`

    The static bearer token to send to the MCP server, such as an API key or personal access token.

    minLength: 1, maxLength: 8192, pattern: `^[^\x00-\x1f\x7f]*$`

  - `mcp_server_url: string`

    URL of the MCP server this credential authenticates against.

    minLength: 1, maxLength: 2047
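
The `token` pattern rejects ASCII control characters, which includes the trailing newline often left on a token read from a file. A minimal sketch of checking the constraints before sending a request, assuming lengths are counted in characters; the helper names and sample values are hypothetical.

```python
import re

# Same character class as the schema pattern: no ASCII control characters.
TOKEN_PATTERN = re.compile(r"[^\x00-\x1f\x7f]*")


def is_valid_token(token: str) -> bool:
    """Hypothetical helper: apply the documented `token` constraints."""
    # Assumption: minLength and maxLength are counted in characters.
    return 1 <= len(token) <= 8192 and TOKEN_PATTERN.fullmatch(token) is not None


def static_bearer_create(token: str, mcp_server_url: str) -> dict:
    """Hypothetical helper: build static bearer create parameters."""
    if not is_valid_token(token):
        raise ValueError("invalid token")
    if not 1 <= len(mcp_server_url) <= 2047:
        raise ValueError("mcp_server_url must be 1 to 2047 characters")
    return {"type": "static_bearer", "token": token, "mcp_server_url": mcp_server_url}


# Placeholder values for illustration only.
params = static_bearer_create("example-token", "https://mcp.example.com")
print(is_valid_token("example-token\n"))  # False
```

The sketch uses `fullmatch` instead of `^...$` because Python's `$` also matches just before a trailing newline, which would let such a token through.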

### Beta Managed Agents Static Bearer Update Params

- `BetaManagedAgentsStaticBearerUpdateParams object`

  Parameters for updating a static bearer token credential. The `mcp_server_url` is immutable.

  - `type: "static_bearer"`

  - `token: optional string or null`

    The new static bearer token to replace the stored one.

    minLength: 1, maxLength: 8192, pattern: `^[^\x00-\x1f\x7f]*$`
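
Since `mcp_server_url` is immutable, an update can rotate the token but cannot point the credential at another server. A minimal sketch of choosing between an update and a new credential, assuming a changed URL is handled by creating a new credential; the `plan_static_bearer_change` helper and the sample values are hypothetical.

```python
def plan_static_bearer_change(stored_url: str, wanted_url: str, token: str) -> tuple:
    """Hypothetical helper: return an action name and its parameters."""
    if wanted_url == stored_url:
        # Update parameters have no `mcp_server_url` field.
        return "update", {"type": "static_bearer", "token": token}
    # Assumption: a different server needs a new credential.
    return "create", {
        "type": "static_bearer",
        "token": token,
        "mcp_server_url": wanted_url,
    }


# Placeholder values for illustration only.
action, params = plan_static_bearer_change(
    "https://mcp.example.com", "https://mcp.example.com", "new-token"
)
print(action)  # update
```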

### Beta Managed Agents Token Endpoint Auth Basic Param

- `BetaManagedAgentsTokenEndpointAuthBasicParam object`

  Token endpoint uses HTTP Basic authentication with client credentials.

  - `type: "client_secret_basic"`

  - `client_secret: string`

    The OAuth client secret, sent to `token_endpoint` with HTTP Basic authentication.

    minLength: 1, maxLength: 512
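
To show what `client_secret_basic` means on the wire, here is a minimal sketch of the `Authorization` header, assuming the encoding in RFC 6749 section 2.3.1 (form-encode the client ID and secret, then apply HTTP Basic). This page does not specify the exact encoding used, and the `basic_auth_header` helper and sample values are hypothetical.

```python
import base64
from urllib.parse import quote_plus


def basic_auth_header(client_id: str, client_secret: str) -> str:
    """Hypothetical helper: build a client_secret_basic Authorization value."""
    # Assumption: RFC 6749 encoding, where each part is form-encoded first.
    pair = f"{quote_plus(client_id)}:{quote_plus(client_secret)}"
    return "Basic " + base64.b64encode(pair.encode("ascii")).decode("ascii")


# Placeholder values for illustration only.
header = basic_auth_header("example-client", "example:secret")
print(header)
```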

### Beta Managed Agents Token Endpoint Auth Basic Response

- `BetaManagedAgentsTokenEndpointAuthBasicResponse object`

  Token endpoint uses HTTP Basic authentication with client credentials.

  - `type: "client_secret_basic"`

### Beta Managed Agents Token Endpoint Auth Basic Update Param

- `BetaManagedAgentsTokenEndpointAuthBasicUpdateParam object`

  Updated HTTP Basic authentication parameters for the token endpoint.

  - `type: "client_secret_basic"`

  - `client_secret: optional string or null`

    A new OAuth client secret to replace the stored one.

    The credential must already use `client_secret_basic` or `client_secret_post`. Only the secret changes: the credential keeps its current `token_endpoint_auth` type, even if you send the other `type` with this secret.

    minLength: 1, maxLength: 512

### Beta Managed Agents Token Endpoint Auth None Param

- `BetaManagedAgentsTokenEndpointAuthNoneParam object`

  Token endpoint requires no client authentication.

  - `type: "none"`

### Beta Managed Agents Token Endpoint Auth None Response

- `BetaManagedAgentsTokenEndpointAuthNoneResponse object`

  Token endpoint requires no client authentication.

  - `type: "none"`

### Beta Managed Agents Token Endpoint Auth Post Param

- `BetaManagedAgentsTokenEndpointAuthPostParam object`

  Token endpoint uses POST body authentication with client credentials.

  - `type: "client_secret_post"`

  - `client_secret: string`

    The OAuth client secret, sent to `token_endpoint` in the POST body.

    minLength: 1, maxLength: 512
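
With `client_secret_post`, the client credentials travel in the request body rather than in a header. A minimal sketch, assuming the `client_id` and `client_secret` form fields from RFC 6749 section 2.3.1; this page does not specify the exact request, and the `post_auth_body` helper and sample values are hypothetical.

```python
from urllib.parse import urlencode


def post_auth_body(client_id: str, client_secret: str, refresh_token: str) -> str:
    """Hypothetical helper: form-encode a refresh request with body credentials."""
    # Assumption: field names follow RFC 6749.
    return urlencode({
        "grant_type": "refresh_token",
        "refresh_token": refresh_token,
        "client_id": client_id,
        "client_secret": client_secret,
    })


# Placeholder values for illustration only.
body = post_auth_body("example-client", "example-secret", "example-refresh-token")
print(body)
```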

### Beta Managed Agents Token Endpoint Auth Post Response

- `BetaManagedAgentsTokenEndpointAuthPostResponse object`

  Token endpoint uses POST body authentication with client credentials.

  - `type: "client_secret_post"`

### Beta Managed Agents Token Endpoint Auth Post Update Param

- `BetaManagedAgentsTokenEndpointAuthPostUpdateParam object`

  Updated POST body authentication parameters for the token endpoint.

  - `type: "client_secret_post"`

  - `client_secret: optional string or null`

    A new OAuth client secret to replace the stored one.

    The credential must already use `client_secret_basic` or `client_secret_post`. Only the secret changes: the credential keeps its current `token_endpoint_auth` type, even if you send the other `type` with this secret.

    minLength: 1, maxLength: 512
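
Because the stored authentication type does not change when you rotate a secret, one simple approach is to send the credential's current `type` back with the new secret. A minimal sketch, assuming the current type was read from an earlier credential response; the `client_secret_update` helper and the sample values are hypothetical.

```python
SECRET_AUTH_TYPES = ("client_secret_basic", "client_secret_post")


def client_secret_update(current_type: str, new_secret: str) -> dict:
    """Hypothetical helper: build a `token_endpoint_auth` update."""
    # Assumption: `current_type` comes from a previous credential response.
    if current_type not in SECRET_AUTH_TYPES:
        raise ValueError("credential does not use a client secret")
    if not 1 <= len(new_secret) <= 512:
        raise ValueError("client_secret must be 1 to 512 characters")
    # Echo the current type so the request matches what stays stored.
    return {"type": current_type, "client_secret": new_secret}


auth_update = client_secret_update("client_secret_post", "new-secret")
print(auth_update)  # {'type': 'client_secret_post', 'client_secret': 'new-secret'}
```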

### Beta Managed Agents Unrestricted Credential Networking Params

- `BetaManagedAgentsUnrestrictedCredentialNetworkingParams object`

  Substitute the secret on any host the session's Environment network policy permits egress to. The Environment's network policy is the only boundary on where the secret can reach.

  - `type: "unrestricted"`
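
With `unrestricted` networking, the credential adds no host check of its own. A minimal sketch of that rule, assuming the Environment network policy can be modeled as a set of allowed hosts (a simplification, not the actual policy format); the `secret_can_reach` helper and the sample hosts are hypothetical.

```python
def secret_can_reach(networking: dict, host: str, environment_hosts: set) -> bool:
    """Hypothetical helper: model where an unrestricted secret can be used."""
    if networking["type"] != "unrestricted":
        raise ValueError("this sketch only models unrestricted networking")
    # Assumption: the Environment policy is a plain set of allowed hosts.
    return host in environment_hosts


# Placeholder hosts for illustration only.
allowed = {"api.example.com"}
networking = {"type": "unrestricted"}
print(secret_can_reach(networking, "api.example.com", allowed))  # True
print(secret_can_reach(networking, "other.example.com", allowed))  # False
```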

### Beta Managed Agents Unrestricted Credential Networking Response

- `BetaManagedAgentsUnrestrictedCredentialNetworkingResponse object`

  The secret is substituted on any host the session's Environment network policy permits egress to.

  - `type: "unrestricted"`