---
title: Credentials
url: https://platform.claude.com/docs/en/api/beta/organization/claude_tag/bundles/credentials
---

# Credentials

## List Bundle Credentials

**GET** `/v1/organizations/claude_tag/bundles/{bundle_id}/credentials`

List the credentials a Bundle holds, newest first by `created_at`. No secret is returned.

### Path parameters

- `bundle_id: string`

  The Bundle's identifier, starting with `capp_`.

### Query parameters

- `limit: optional number`

  Number of items to return per page, between 1 and 100. Defaults to 20.

  format: int32, maximum: 100

- `page: optional string`

  Opaque cursor from a previous response's `next_page`.

### Headers

- `"anthropic-version": optional string`

  The version of the Claude API you want to use.

  Read more about [versioning and our version history](https://platform.claude.com/docs/en/api/versioning?sdk=http).

- `"anthropic-beta": optional array of AnthropicBeta`

  This endpoint is in beta: requests must send `experimental-claude-tag-2026-10-21` in this header.

  - `string`

  - `"computer-use-2024-10-22"`

  - `"computer-use-2025-01-24"`

  - `"output-128k-2025-02-19"`

  - `"mcp-client-2025-04-04"`

  - `"mcp-client-2025-11-20"`

  - `"dev-full-thinking-2025-05-14"`

  - `"interleaved-thinking-2025-05-14"`

  - `"code-execution-2025-05-22"`

  - `"context-1m-2025-08-07"`

  - `"context-management-2025-06-27"`

  - `"model-context-window-exceeded-2025-08-26"`

  - `"fast-mode-2026-02-01"`

  - `"output-300k-2026-03-24"`

  - `"user-profiles-2026-03-24"`

  - `"user-profiles-2026-08-18"`

  - `"user-profiles-2026-09-04"`

  - `"advisor-tool-2026-03-01"`

  - `"managed-agents-2026-04-01"`

  - `"dreaming-2026-04-21"`

  - `"thinking-token-count-2026-05-13"`

  - `"server-side-fallback-2026-06-01"`

  - `"server-side-fallback-2026-07-01"`

  - `"fallback-credit-2026-06-01"`

  - `"fallback-credit-2026-07-01"`

  - `"agent-memory-2026-07-22"`

  - `"mid-conversation-tool-changes-2026-07-01"`

  - `"compact-2026-01-12"`

  - `"computer-use-2025-11-24"`

  - `"mcp-tunnels-2026-06-22"`

  - `"structured-outputs-2025-11-13"`

  - `"task-budgets-2026-03-13"`

  - `"thinking-display-updates-2026-08-18"`

  - `"mid-conversation-output-config-2026-07-01"`

  - `"thinking-binding-controls-2026-08-01"`

  - `"mid-conversation-system-clear-at-2026-08-21"`

  - `"compact-2026-09-04"`

  - `"inline-tools-2026-09-15"`

  - `"mcp-client-2026-09-15"`

  - `"ce-plugins-2026-09-01"`

  - `"spend-limit-reads-2026-09-26"`

  - `"telemetry-destinations-2026-08-11"`

  - `"webhooks-2026-10-07"`

  - `"admin-user-sign-out-2026-10-08"`

  - `"message-threads-2026-08-12"`

  - `"analytics-usage-cost-2026-08-24"`

  - `"experimental-claude-tag-2026-10-21"`

  - `"admin-ip-allowlist-2026-10-22"`

  - `"ce-claude-code-managed-settings-2026-10-06"`

  - `"ce-connectors-2026-09-16"`

  - `"ce-project-tags-2026-10-09"`

  - `"efs-2026-10-01"`

  - `"google-managed-data-controls-2026-09-01"`

  - `"mcp-client-2026-11-21"`

  - `"platform-efs-attestation-2026-11-05"`

  - `"resumption-2026-10-08"`

  - `"thinking-display-titles-2026-12-01"`

  - `"user-profiles-billing-2026-10-01"`

### Returns

- `data: array of BetaClaudeTagBundleCredential`

  Credentials on this page, newest first.

  - `type: "bundle_credential"`

  - `id: string`

    The credential's identifier. Starts with `apc_`.

  - `allowed_hosts: array of string`

    The hosts the credential is sent to. Never empty. Each entry is either a hostname or `*.` followed by a domain. The `*.` form covers the hosts under that domain, but not the domain itself.

  - `auth: BetaClaudeTagBundleCredentialAuth`

    How the credential authenticates.

    - `BetaClaudeTagBundleCredentialBearerAuth object`

      The credential sends fixed headers.

      - `type: "bearer"`

      - `headers: array of BetaClaudeTagBundleCredentialHeader`

        The headers it sends. Their values are never returned.

        - `name: string`

          The header's name.

    - `BetaClaudeTagBundleCredentialBasicAuth object`

      The credential sends a username and password by HTTP Basic authentication. Neither is returned.

      - `type: "basic"`

    - `BetaClaudeTagBundleCredentialAnthropicOIDCAuth object`

      A credential of the type `anthropic_oidc`, which is managed in claude.ai.

      - `type: "anthropic_oidc"`

    - `BetaClaudeTagBundleCredentialAWSSigV4Auth object`

      A credential of the type `aws_sigv4`, which is managed in claude.ai.

      - `type: "aws_sigv4"`

    - `BetaClaudeTagBundleCredentialBodyParamAuth object`

      A credential of the type `body_param`, which is managed in claude.ai.

      - `type: "body_param"`

    - `BetaClaudeTagBundleCredentialGCPServiceAccountKeyAuth object`

      An access token that Claude Tag gets with a Google Cloud service-account key.

      - `type: "gcp_service_account_key"`

      - `scope: string`

        The scope of its access tokens.

      - `subject: string or null`

        The email address of the Google Workspace user it acts as. Null when it acts as the service account.

    - `BetaClaudeTagBundleCredentialMCPOAuthAuth object`

      A credential of the type `mcp_oauth`, which is managed in claude.ai.

      - `type: "mcp_oauth"`

    - `BetaClaudeTagBundleCredentialOAuth2AuthorizationCodeAuth object`

      A credential of the type `oauth2_authorization_code`, which is managed in claude.ai.

      - `type: "oauth2_authorization_code"`

    - `BetaClaudeTagBundleCredentialOAuth2ClientCredentialsAuth object`

      A credential of the type `oauth2_client_credentials`, which is managed in claude.ai.

      - `type: "oauth2_client_credentials"`

    - `BetaClaudeTagBundleCredentialOAuth2JWTBearerAuth object`

      An access token that Claude Tag gets with a signed JWT (RFC 7523).

      - `type: "oauth2_jwt_bearer"`

      - `audience: string`

        The JWT's `aud` claim.

      - `issuer: string`

        The JWT's `iss` claim.

      - `jwt_lifetime_seconds: number`

        How many seconds each JWT is valid.

        format: int32

      - `scope: string or null`

        The JWT's `scope` claim. Null when it has none.

      - `subject: string or null`

        The JWT's `sub` claim. Null when it has none.

      - `token_endpoint: string`

        The URL that exchanges the JWT for an access token.

    - `BetaClaudeTagBundleCredentialGCPIAPAuth object`

      A credential of the type `gcp_iap`, which is managed in claude.ai.

      - `type: "gcp_iap"`

  - `bundle_id: string`

    The Bundle's identifier. Starts with `capp_`.

  - `created_at: string`

    Time the credential was created.

    format: date-time

  - `display_name: string`

    The credential's name. Always set.

  - `last_used_at: string or null`

    Time the credential was last sent. Null when it has never been sent. This value can lag behind the most recent use.

    format: date-time

  - `path_prefixes: array of string or null`

    The path prefixes the credential is sent to. Empty when every path is allowed. Null when `read_only` is true.

  - `read_only: boolean`

    True when this API cannot update or delete the credential. Change such a credential in claude.ai instead.

  - `updated_at: string`

    Time of the last change to the credential.

    format: date-time

- `next_page: string or null`

  Cursor for the next page. Null on the last page.
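
The rules for `allowed_hosts` and `path_prefixes` decide which requests carry the credential. This minimal sketch models them locally. The functions `host_matches` and `path_matches` are hypothetical. It assumes lowercase hostnames, that a `*.` entry covers hosts at any depth under the domain, and that a path prefix is a plain string prefix; the service may normalize hosts and paths differently.

```bash
# Hypothetical helper: succeed when host $2 is covered by allowed_hosts entry $1.
host_matches() {
  case "$1" in
    '*.'*)
      suffix=${1#?}                # drop the "*", leaving ".domain"
      case "$2" in
        ?*"$suffix") return 0 ;;   # needs text before ".domain" (any depth is assumed)
        *) return 1 ;;             # the bare domain is not covered
      esac
      ;;
    *) [ "$1" = "$2" ] ;;          # a plain hostname must match exactly
  esac
}

# Hypothetical helper: succeed when path $1 starts with one of the remaining arguments.
path_matches() {
  request_path=$1
  shift
  if [ "$#" -eq 0 ]; then
    return 0                       # an empty list allows every path
  fi
  for prefix in "$@"; do
    case "$request_path" in
      "$prefix"*) return 0 ;;      # assumed: plain string-prefix comparison
    esac
  done
  return 1
}
```

For example, `host_matches '*.example.com' api.example.com` succeeds, while `host_matches '*.example.com' example.com` fails.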

### Errors

Any method can also return the general [HTTP errors](https://platform.claude.com/docs/en/api/errors?sdk=http).

Each code below is the value of `error.details.error_code` in the response body.

- `api_key_scope_missing` (HTTP status 403)

  The API key lacks the scope the request needs: `read:claude_tag` for a read, `write:claude_tag` for a change.

- `claude_tag_writes_not_enabled` (HTTP status 403)

  Changes through the Claude Tag API are not enabled for the organization.

- `compliance_configuration_restricted` (HTTP status 403)

  The organization's compliance configuration does not let Claude Tag store anything new.

- `organization_level_scoped_api_key_required` (HTTP status 403)

  The request did not authenticate with a scoped API key that is bound at the organization level.
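
These codes all share HTTP status 403, so a script has to read `error.details.error_code` to tell them apart. The sketch below is one way to do that without a JSON parser. The functions `error_code` and `required_scope` are hypothetical. It assumes the key `error_code` appears once in the body, and that a GET is a read while any other method is a change.

```bash
# Hypothetical helper: read a response body on stdin and print its error code.
# Assumes "error_code" appears once; prints nothing when the key is absent.
error_code() {
  sed -n 's/.*"error_code"[[:space:]]*:[[:space:]]*"\([^"]*\)".*/\1/p'
}

# Hypothetical helper: print the scope an API key needs for HTTP method $1.
# Assumes GET is a read and every other method is a change.
required_scope() {
  case "$1" in
    GET) echo 'read:claude_tag' ;;
    *)   echo 'write:claude_tag' ;;
  esac
}
```

Leave out curl's `--fail` flag when you pipe a response into `error_code`, because that flag discards the body of an error response.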

### Example

```bash
curl https://api.anthropic.com/v1/organizations/claude_tag/bundles/$BUNDLE_ID/credentials \
    -H 'anthropic-version: 2026-10-21' \
    -H 'anthropic-beta: experimental-claude-tag-2026-10-21' \
    -H "Authorization: Bearer $ANTHROPIC_API_KEY"
```

#### Response (200)

```json
{
  "data": [
    {
      "id": "apc_01SvpyRQK3nN6eH9uhRA7n1q",
      "allowed_hosts": [
        "api.example.com"
      ],
      "auth": {
        "headers": [
          {
            "name": "Authorization"
          }
        ],
        "type": "bearer"
      },
      "bundle_id": "capp_011CZkZjLP1cWxj5EtMmdgbq",
      "created_at": "2026-12-09T18:00:00Z",
      "display_name": "Internal billing API",
      "last_used_at": null,
      "path_prefixes": [
        "/api/v1/"
      ],
      "read_only": false,
      "type": "bundle_credential",
      "updated_at": "2026-12-09T18:00:00Z"
    }
  ],
  "next_page": "next_page"
}
```
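
To read every credential, pass each response's `next_page` back as `page` until it is null. A minimal sketch of that loop follows. The functions `fetch_page`, `next_cursor`, and `list_all_credentials` are hypothetical. The `sed` extraction assumes the cursor contains no quotes or JSON escapes; a JSON parser is the safer choice in production.

```bash
# Hypothetical helper: fetch one page. $1 is the cursor, empty for the first page.
fetch_page() {
  if [ -n "$1" ]; then
    set -- --data-urlencode "page=$1"
  else
    set --
  fi
  # -G sends the --data-urlencode values as query parameters on a GET request.
  curl -sS --fail -G \
      "https://api.anthropic.com/v1/organizations/claude_tag/bundles/$BUNDLE_ID/credentials" \
      --data-urlencode 'limit=100' "$@" \
      -H 'anthropic-version: 2026-10-21' \
      -H 'anthropic-beta: experimental-claude-tag-2026-10-21' \
      -H "Authorization: Bearer $ANTHROPIC_API_KEY"
}

# Hypothetical helper: print next_page from a body on stdin, or nothing when it is null.
# Assumes the cursor contains no quotes or JSON escapes.
next_cursor() {
  sed -n 's/.*"next_page"[[:space:]]*:[[:space:]]*"\([^"]*\)".*/\1/p'
}

# Hypothetical helper: print the body of every page, stopping after the last one.
list_all_credentials() {
  cursor=''
  while :; do
    body=$(fetch_page "$cursor") || return 1
    printf '%s\n' "$body"
    cursor=$(printf '%s\n' "$body" | next_cursor)
    [ -n "$cursor" ] || break
  done
}
```

The cursor is opaque, so the loop passes it back unchanged apart from URL encoding.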

## Create Bundle Credential

**POST** `/v1/organizations/claude_tag/bundles/{bundle_id}/credentials`

Add a credential to a Bundle. Sessions that use the Bundle can then reach the credential's hosts and paths with any HTTP method, and Claude Tag adds the credential to those requests. In an Anthropic-hosted environment, this does not apply to Claude's fetch tool or to API requests and Git operations on GitHub.

The secret is not tested against the service, and no response returns it.

You can retry the request after a timeout or a 5xx response: the retry returns 409 if the credential was already stored.
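
That retry behavior can be sketched as follows. The functions `post_credential` and `create_with_retry`, the `RETRY_DELAY` variable, the 30-second timeout, and the three-attempt limit are all illustrative assumptions. On a 409, the sketch checks for the code `credential_already_exists`, which means another credential of the Bundle has the same `allowed_hosts` and `path_prefixes`.

```bash
# Hypothetical helper: POST the JSON file $1, save the response body to $2,
# and print the HTTP status. The 30-second timeout is an arbitrary choice.
post_credential() {
  curl -sS --max-time 30 -o "$2" -w '%{http_code}' \
      "https://api.anthropic.com/v1/organizations/claude_tag/bundles/$BUNDLE_ID/credentials" \
      -H 'Content-Type: application/json' \
      -H 'anthropic-version: 2026-10-21' \
      -H 'anthropic-beta: experimental-claude-tag-2026-10-21' \
      -H "Authorization: Bearer $ANTHROPIC_API_KEY" \
      --data-binary "@$1"
}

# Hypothetical helper: try up to three times, retrying only when curl fails or on a 5xx.
create_with_retry() {
  attempt=1
  while [ "$attempt" -le 3 ]; do
    http_status=$(post_credential "$1" "$2") || http_status=000  # 000: curl failed
    case "$http_status" in
      200) echo 'created'; return 0 ;;
      409)
        # This code means the Bundle has a credential with the same hosts and path prefixes.
        if [ "$attempt" -gt 1 ] && grep -q 'credential_already_exists' "$2"; then
          echo 'already stored'; return 0
        fi
        echo 'conflict'; return 1
        ;;
      000|5??) sleep "${RETRY_DELAY:-2}"; attempt=$((attempt + 1)) ;;
      *) echo "failed: $http_status"; return 1 ;;
    esac
  done
  echo 'gave up'
  return 1
}
```

A 409 with this code only shows that some credential with the same `allowed_hosts` and `path_prefixes` exists. List the Bundle's credentials to confirm it is the one you sent and to find its `id`.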

### Path parameters

- `bundle_id: string`

  The Bundle's identifier, starting with `capp_`.

### Headers

- `"anthropic-version": optional string`

  The version of the Claude API you want to use.

  Read more about [versioning and our version history](https://platform.claude.com/docs/en/api/versioning?sdk=http).

- `"anthropic-beta": optional array of AnthropicBeta`

  This endpoint is in beta: requests must send `experimental-claude-tag-2026-10-21` in this header.

  - `string`

  - `"computer-use-2024-10-22"`

  - `"computer-use-2025-01-24"`

  - `"output-128k-2025-02-19"`

  - `"mcp-client-2025-04-04"`

  - `"mcp-client-2025-11-20"`

  - `"dev-full-thinking-2025-05-14"`

  - `"interleaved-thinking-2025-05-14"`

  - `"code-execution-2025-05-22"`

  - `"context-1m-2025-08-07"`

  - `"context-management-2025-06-27"`

  - `"model-context-window-exceeded-2025-08-26"`

  - `"fast-mode-2026-02-01"`

  - `"output-300k-2026-03-24"`

  - `"user-profiles-2026-03-24"`

  - `"user-profiles-2026-08-18"`

  - `"user-profiles-2026-09-04"`

  - `"advisor-tool-2026-03-01"`

  - `"managed-agents-2026-04-01"`

  - `"dreaming-2026-04-21"`

  - `"thinking-token-count-2026-05-13"`

  - `"server-side-fallback-2026-06-01"`

  - `"server-side-fallback-2026-07-01"`

  - `"fallback-credit-2026-06-01"`

  - `"fallback-credit-2026-07-01"`

  - `"agent-memory-2026-07-22"`

  - `"mid-conversation-tool-changes-2026-07-01"`

  - `"compact-2026-01-12"`

  - `"computer-use-2025-11-24"`

  - `"mcp-tunnels-2026-06-22"`

  - `"structured-outputs-2025-11-13"`

  - `"task-budgets-2026-03-13"`

  - `"thinking-display-updates-2026-08-18"`

  - `"mid-conversation-output-config-2026-07-01"`

  - `"thinking-binding-controls-2026-08-01"`

  - `"mid-conversation-system-clear-at-2026-08-21"`

  - `"compact-2026-09-04"`

  - `"inline-tools-2026-09-15"`

  - `"mcp-client-2026-09-15"`

  - `"ce-plugins-2026-09-01"`

  - `"spend-limit-reads-2026-09-26"`

  - `"telemetry-destinations-2026-08-11"`

  - `"webhooks-2026-10-07"`

  - `"admin-user-sign-out-2026-10-08"`

  - `"message-threads-2026-08-12"`

  - `"analytics-usage-cost-2026-08-24"`

  - `"experimental-claude-tag-2026-10-21"`

  - `"admin-ip-allowlist-2026-10-22"`

  - `"ce-claude-code-managed-settings-2026-10-06"`

  - `"ce-connectors-2026-09-16"`

  - `"ce-project-tags-2026-10-09"`

  - `"efs-2026-10-01"`

  - `"google-managed-data-controls-2026-09-01"`

  - `"mcp-client-2026-11-21"`

  - `"platform-efs-attestation-2026-11-05"`

  - `"resumption-2026-10-08"`

  - `"thinking-display-titles-2026-12-01"`

  - `"user-profiles-billing-2026-10-01"`

### Body parameters

- `allowed_hosts: array of string`

  The hosts to send the credential to, 1 to 100 entries. Each entry is either a hostname or `*.` followed by a domain. The `*.` form covers the hosts under that domain, but not the domain itself.

- `auth: BetaClaudeTagBundleCredentialAuthParam`

  How the credential authenticates.

  - `BetaClaudeTagBundleCredentialBearerAuthParam object`

    Send fixed headers. Each replaces a header of the same name that the session sent.

    - `type: "bearer"`

    - `headers: array of BetaClaudeTagBundleCredentialHeaderParam`

      The headers to send, 1 to 16.

      - `name: string`

        An HTTP header name, up to 128 bytes.

      - `value: string`

        The header's full value, including any scheme, as in `Bearer sk_...`. Up to 8,192 bytes. Never returned.

  - `BetaClaudeTagBundleCredentialBasicAuthParam object`

    Send a username and password by HTTP Basic authentication.

    - `type: "basic"`

    - `password: string`

      The password, up to 8,192 bytes. It can be empty. Never returned.

    - `username: string`

      The username, 1 to 512 bytes. Never returned.

  - `BetaClaudeTagBundleCredentialGCPServiceAccountKeyAuthParam object`

    Send an access token that Claude Tag gets with a Google Cloud service-account key.

    - `type: "gcp_service_account_key"`

    - `key: string`

      The JSON key file of a Google Cloud service account. Never returned.

    - `scope: string`

      One or more OAuth scopes, separated by spaces.

    - `subject: optional string or null`

      The email address of the Google Workspace user to act as. When null, the credential acts as the service account.

  - `BetaClaudeTagBundleCredentialOAuth2JWTBearerAuthParam object`

    Send an access token that Claude Tag gets with a signed JWT (RFC 7523).

    - `type: "oauth2_jwt_bearer"`

    - `audience: string`

      The JWT's `aud` claim.

    - `issuer: string`

      The JWT's `iss` claim.

    - `private_key: string`

      An unencrypted RSA private key in PEM format. Never returned.

    - `token_endpoint: string`

      The HTTPS URL that exchanges the JWT for an access token.

    - `jwt_lifetime_seconds: optional number or null`

      How many seconds each JWT is valid, 1 to 3,600. Defaults to 300.

      format: int32

    - `scope: optional string or null`

      The JWT's `scope` claim. Null omits the claim.

    - `subject: optional string or null`

      The JWT's `sub` claim. Null omits the claim.

- `display_name: string`

  A single-line name, up to 255 characters.

- `path_prefixes: optional array of string or null`

  The path prefixes to send the credential to. Up to 8 entries of up to 128 bytes, each starting with `/`. Null or an empty list allows every path.
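
The limits on `allowed_hosts` and `path_prefixes` can be checked before the request is sent. This is a minimal sketch: the functions `check_host_count` and `check_path_prefixes` are hypothetical, they cover only the limits listed here, and the service may apply further validation.

```bash
# Hypothetical helper: succeed when given 1 to 100 allowed_hosts entries.
check_host_count() {
  [ "$#" -ge 1 ] && [ "$#" -le 100 ]
}

# Hypothetical helper: succeed when the arguments fit the path_prefixes limits.
check_path_prefixes() {
  if [ "$#" -gt 8 ]; then
    echo 'too many path prefixes (limit: 8)' >&2
    return 1
  fi
  for prefix in "$@"; do
    case "$prefix" in
      /*) ;;                                        # starts with "/", as required
      *) echo "must start with /: $prefix" >&2; return 1 ;;
    esac
    # The limit is in bytes, so count with wc -c rather than by character.
    bytes=$(printf '%s' "$prefix" | wc -c | tr -d ' ')
    if [ "$bytes" -gt 128 ]; then
      echo "longer than 128 bytes: $prefix" >&2
      return 1
    fi
  done
  return 0                                          # an empty list is valid
}
```

Quote wildcard entries, as in `check_host_count '*.example.com'`, so the shell does not expand them as filenames.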

### Returns

- `BetaClaudeTagBundleCredential object`

  A secret a Bundle holds for an outside service. Claude Tag adds it to the requests that a session sends to that service, and does not give it to the session.

  - `type: "bundle_credential"`

  - `id: string`

    The credential's identifier. Starts with `apc_`.

  - `allowed_hosts: array of string`

    The hosts the credential is sent to. Never empty. Each entry is either a hostname or `*.` followed by a domain. The `*.` form covers the hosts under that domain, but not the domain itself.

  - `auth: BetaClaudeTagBundleCredentialAuth`

    How the credential authenticates.

    - `BetaClaudeTagBundleCredentialBearerAuth object`

      The credential sends fixed headers.

      - `type: "bearer"`

      - `headers: array of BetaClaudeTagBundleCredentialHeader`

        The headers it sends. Their values are never returned.

        - `name: string`

          The header's name.

    - `BetaClaudeTagBundleCredentialBasicAuth object`

      The credential sends a username and password by HTTP Basic authentication. Neither is returned.

      - `type: "basic"`

    - `BetaClaudeTagBundleCredentialAnthropicOIDCAuth object`

      A credential of the type `anthropic_oidc`, which is managed in claude.ai.

      - `type: "anthropic_oidc"`

    - `BetaClaudeTagBundleCredentialAWSSigV4Auth object`

      A credential of the type `aws_sigv4`, which is managed in claude.ai.

      - `type: "aws_sigv4"`

    - `BetaClaudeTagBundleCredentialBodyParamAuth object`

      A credential of the type `body_param`, which is managed in claude.ai.

      - `type: "body_param"`

    - `BetaClaudeTagBundleCredentialGCPServiceAccountKeyAuth object`

      An access token that Claude Tag gets with a Google Cloud service-account key.

      - `type: "gcp_service_account_key"`

      - `scope: string`

        The scope of its access tokens.

      - `subject: string or null`

        The email address of the Google Workspace user it acts as. Null when it acts as the service account.

    - `BetaClaudeTagBundleCredentialMCPOAuthAuth object`

      A credential of the type `mcp_oauth`, which is managed in claude.ai.

      - `type: "mcp_oauth"`

    - `BetaClaudeTagBundleCredentialOAuth2AuthorizationCodeAuth object`

      A credential of the type `oauth2_authorization_code`, which is managed in claude.ai.

      - `type: "oauth2_authorization_code"`

    - `BetaClaudeTagBundleCredentialOAuth2ClientCredentialsAuth object`

      A credential of the type `oauth2_client_credentials`, which is managed in claude.ai.

      - `type: "oauth2_client_credentials"`

    - `BetaClaudeTagBundleCredentialOAuth2JWTBearerAuth object`

      An access token that Claude Tag gets with a signed JWT (RFC 7523).

      - `type: "oauth2_jwt_bearer"`

      - `audience: string`

        The JWT's `aud` claim.

      - `issuer: string`

        The JWT's `iss` claim.

      - `jwt_lifetime_seconds: number`

        How many seconds each JWT is valid.

        format: int32

      - `scope: string or null`

        The JWT's `scope` claim. Null when it has none.

      - `subject: string or null`

        The JWT's `sub` claim. Null when it has none.

      - `token_endpoint: string`

        The URL that exchanges the JWT for an access token.

    - `BetaClaudeTagBundleCredentialGCPIAPAuth object`

      A credential of the type `gcp_iap`, which is managed in claude.ai.

      - `type: "gcp_iap"`

  - `bundle_id: string`

    The Bundle's identifier. Starts with `capp_`.

  - `created_at: string`

    Time the credential was created.

    format: date-time

  - `display_name: string`

    The credential's name. Always set.

  - `last_used_at: string or null`

    Time the credential was last sent. Null when it has never been sent. This value can lag behind the most recent use.

    format: date-time

  - `path_prefixes: array of string or null`

    The path prefixes the credential is sent to. Empty when every path is allowed. Null when `read_only` is true.

  - `read_only: boolean`

    True when this API cannot update or delete the credential. Change such a credential in claude.ai instead.

  - `updated_at: string`

    Time of the last change to the credential.

    format: date-time

### Errors

Any method can also return the general [HTTP errors](https://platform.claude.com/docs/en/api/errors?sdk=http).

Each code below is the value of `error.details.error_code` in the response body.

- `bundle_attachment_not_supported` (HTTP status 400)

  The Bundle has an attachment this API does not support editing, so the Bundle can be changed only in claude.ai.

- `bundle_on_call` (HTTP status 400)

  The Bundle is managed in claude.ai and cannot be changed through the API.

- `cmek_not_ruled_out` (HTTP status 400)

  The request is not supported for an organization that may use customer-managed encryption keys.

- `cmek_operation_unsupported` (HTTP status 400)

  The request is not supported for an organization that uses customer-managed encryption keys.

- `credential_auth_required` (HTTP status 400)

  The update leaves the secret out, but it either lets the credential match a request that it did not match before or changes a setting in `auth`.

- `credential_host_not_allowed` (HTTP status 400)

  The request includes a host that no credential may reach.

- `credential_host_restricted` (HTTP status 400)

  The organization has a network rule that blocks requests to a host in the request or requires approval for them.

- `credential_limit_exceeded` (HTTP status 400)

  The Bundle holds as many credentials as it can. Only a create returns this.

- `api_key_scope_missing` (HTTP status 403)

  The API key lacks the scope the request needs: `read:claude_tag` for a read, `write:claude_tag` for a change.

- `claude_tag_writes_not_enabled` (HTTP status 403)

  Changes through the Claude Tag API are not enabled for the organization.

- `compliance_configuration_restricted` (HTTP status 403)

  The organization's compliance configuration does not let Claude Tag store anything new.

- `organization_level_scoped_api_key_required` (HTTP status 403)

  The request did not authenticate with a scoped API key that is bound at the organization level.

- `remote_sessions_not_enabled` (HTTP status 403)

  Remote sessions are not enabled for the organization.

- `credential_already_exists` (HTTP status 409)

  Another credential of the Bundle has the same `allowed_hosts` and `path_prefixes`.

- `credential_host_in_use` (HTTP status 409)

  `allowed_hosts` covers a host that a read-only credential of the Bundle also covers.
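
The codes above call for different fixes, which a script can report to whoever runs it. The function `create_error_action` below is hypothetical, and its grouping is one reading of the descriptions, not a classification the API defines.

```bash
# Hypothetical helper: print a suggested next step for error code $1.
# The grouping is an assumption drawn from the error descriptions.
create_error_action() {
  case "$1" in
    credential_auth_required|credential_host_not_allowed|\
    credential_already_exists|credential_host_in_use)
      echo 'change the request' ;;
    credential_limit_exceeded)
      echo 'free a slot in the Bundle' ;;
    bundle_attachment_not_supported|bundle_on_call)
      echo 'change the Bundle in claude.ai' ;;
    api_key_scope_missing|organization_level_scoped_api_key_required)
      echo 'use a different API key' ;;
    cmek_*|credential_host_restricted|claude_tag_writes_not_enabled|\
    compliance_configuration_restricted|remote_sessions_not_enabled)
      echo 'check the organization settings' ;;
    *)
      echo 'see the general HTTP errors' ;;   # any code not listed on this page
  esac
}
```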

### Example

```bash
curl https://api.anthropic.com/v1/organizations/claude_tag/bundles/$BUNDLE_ID/credentials \
    -H 'Content-Type: application/json' \
    -H 'anthropic-version: 2026-10-21' \
    -H 'anthropic-beta: experimental-claude-tag-2026-10-21' \
    -H "Authorization: Bearer $ANTHROPIC_API_KEY" \
    -d '{
          "allowed_hosts": [
            "api.example.com"
          ],
          "auth": {
            "headers": [
              {
                "name": "Authorization",
                "value": "Bearer YOUR_TOKEN"
              }
            ],
            "type": "bearer"
          },
          "display_name": "Internal billing API",
          "path_prefixes": [
            "/api/v1/"
          ]
        }'
```

#### Response (200)

```json
{
  "id": "apc_01SvpyRQK3nN6eH9uhRA7n1q",
  "allowed_hosts": [
    "api.example.com"
  ],
  "auth": {
    "headers": [
      {
        "name": "Authorization"
      }
    ],
    "type": "bearer"
  },
  "bundle_id": "capp_011CZkZjLP1cWxj5EtMmdgbq",
  "created_at": "2026-12-09T18:00:00Z",
  "display_name": "Internal billing API",
  "last_used_at": null,
  "path_prefixes": [
    "/api/v1/"
  ],
  "read_only": false,
  "type": "bundle_credential",
  "updated_at": "2026-12-09T18:00:00Z"
}
```
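
An `oauth2_jwt_bearer` credential carries a multi-line PEM key, which has to become a single JSON string. This sketch builds such a request body. The function `jwt_bearer_body` and the host, audience, issuer, endpoint, and display name are placeholders. It assumes the key file has LF line endings and contains no quotes or backslashes, so only the newlines need escaping.

```bash
# Hypothetical helper: print a create body that embeds the PEM key file $1.
jwt_bearer_body() {
  # Join the lines with a literal \n. Assumes LF endings and no quotes or backslashes.
  key=$(awk '{ printf "%s%s", $0, "\\n" }' "$1")
  # The host, audience, issuer, token_endpoint, and display_name are placeholders.
  cat <<EOF
{
  "allowed_hosts": ["api.example.com"],
  "auth": {
    "type": "oauth2_jwt_bearer",
    "audience": "https://auth.example.com",
    "issuer": "example-client-id",
    "private_key": "$key",
    "token_endpoint": "https://auth.example.com/oauth/token",
    "jwt_lifetime_seconds": 300
  },
  "display_name": "Example JWT bearer credential",
  "path_prefixes": ["/api/v1/"]
}
EOF
}
```

Pipe the output into curl with `--data-binary @-` in place of `-d '...'`, which keeps the key out of the command line and the shell history.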

## Get Bundle Credential

**GET** `/v1/organizations/claude_tag/bundles/{bundle_id}/credentials/{credential_id}`

Get one credential of a Bundle. No secret is returned.

### Path parameters

- `bundle_id: string`

  The Bundle's identifier, starting with `capp_`.

- `credential_id: string`

  The credential's identifier, starting with `apc_`.

### Headers

- `"anthropic-version": optional string`

  The version of the Claude API you want to use.

  Read more about [versioning and our version history](https://platform.claude.com/docs/en/api/versioning?sdk=http).

- `"anthropic-beta": optional array of AnthropicBeta`

  This endpoint is in beta: requests must send `experimental-claude-tag-2026-10-21` in this header.

  - `string`

  - `"computer-use-2024-10-22"`

  - `"computer-use-2025-01-24"`

  - `"output-128k-2025-02-19"`

  - `"mcp-client-2025-04-04"`

  - `"mcp-client-2025-11-20"`

  - `"dev-full-thinking-2025-05-14"`

  - `"interleaved-thinking-2025-05-14"`

  - `"code-execution-2025-05-22"`

  - `"context-1m-2025-08-07"`

  - `"context-management-2025-06-27"`

  - `"model-context-window-exceeded-2025-08-26"`

  - `"fast-mode-2026-02-01"`

  - `"output-300k-2026-03-24"`

  - `"user-profiles-2026-03-24"`

  - `"user-profiles-2026-08-18"`

  - `"user-profiles-2026-09-04"`

  - `"advisor-tool-2026-03-01"`

  - `"managed-agents-2026-04-01"`

  - `"dreaming-2026-04-21"`

  - `"thinking-token-count-2026-05-13"`

  - `"server-side-fallback-2026-06-01"`

  - `"server-side-fallback-2026-07-01"`

  - `"fallback-credit-2026-06-01"`

  - `"fallback-credit-2026-07-01"`

  - `"agent-memory-2026-07-22"`

  - `"mid-conversation-tool-changes-2026-07-01"`

  - `"compact-2026-01-12"`

  - `"computer-use-2025-11-24"`

  - `"mcp-tunnels-2026-06-22"`

  - `"structured-outputs-2025-11-13"`

  - `"task-budgets-2026-03-13"`

  - `"thinking-display-updates-2026-08-18"`

  - `"mid-conversation-output-config-2026-07-01"`

  - `"thinking-binding-controls-2026-08-01"`

  - `"mid-conversation-system-clear-at-2026-08-21"`

  - `"compact-2026-09-04"`

  - `"inline-tools-2026-09-15"`

  - `"mcp-client-2026-09-15"`

  - `"ce-plugins-2026-09-01"`

  - `"spend-limit-reads-2026-09-26"`

  - `"telemetry-destinations-2026-08-11"`

  - `"webhooks-2026-10-07"`

  - `"admin-user-sign-out-2026-10-08"`

  - `"message-threads-2026-08-12"`

  - `"analytics-usage-cost-2026-08-24"`

  - `"experimental-claude-tag-2026-10-21"`

  - `"admin-ip-allowlist-2026-10-22"`

  - `"ce-claude-code-managed-settings-2026-10-06"`

  - `"ce-connectors-2026-09-16"`

  - `"ce-project-tags-2026-10-09"`

  - `"efs-2026-10-01"`

  - `"google-managed-data-controls-2026-09-01"`

  - `"mcp-client-2026-11-21"`

  - `"platform-efs-attestation-2026-11-05"`

  - `"resumption-2026-10-08"`

  - `"thinking-display-titles-2026-12-01"`

  - `"user-profiles-billing-2026-10-01"`

### Returns

- `BetaClaudeTagBundleCredential object`

  A secret a Bundle holds for an outside service. Claude Tag adds it to the requests that a session sends to that service, and does not give it to the session.

  - `type: "bundle_credential"`

  - `id: string`

    The credential's identifier. Starts with `apc_`.

  - `allowed_hosts: array of string`

    The hosts the credential is sent to. Never empty. Each entry is either a hostname or `*.` followed by a domain. The `*.` form covers the hosts under that domain, but not the domain itself.

  - `auth: BetaClaudeTagBundleCredentialAuth`

    How the credential authenticates.

    - `BetaClaudeTagBundleCredentialBearerAuth object`

      The credential sends fixed headers.

      - `type: "bearer"`

      - `headers: array of BetaClaudeTagBundleCredentialHeader`

        The headers it sends. Their values are never returned.

        - `name: string`

          The header's name.

    - `BetaClaudeTagBundleCredentialBasicAuth object`

      The credential sends a username and password by HTTP Basic authentication. Neither is returned.

      - `type: "basic"`

    - `BetaClaudeTagBundleCredentialAnthropicOIDCAuth object`

      A credential of the type `anthropic_oidc`, which is managed in claude.ai.

      - `type: "anthropic_oidc"`

    - `BetaClaudeTagBundleCredentialAWSSigV4Auth object`

      A credential of the type `aws_sigv4`, which is managed in claude.ai.

      - `type: "aws_sigv4"`

    - `BetaClaudeTagBundleCredentialBodyParamAuth object`

      A credential of the type `body_param`, which is managed in claude.ai.

      - `type: "body_param"`

    - `BetaClaudeTagBundleCredentialGCPServiceAccountKeyAuth object`

      An access token that Claude Tag gets with a Google Cloud service-account key.

      - `type: "gcp_service_account_key"`

      - `scope: string`

        The scope of its access tokens.

      - `subject: string or null`

        The email address of the Google Workspace user it acts as. Null when it acts as the service account.

    - `BetaClaudeTagBundleCredentialMCPOAuthAuth object`

      A credential of the type `mcp_oauth`, which is managed in claude.ai.

      - `type: "mcp_oauth"`

    - `BetaClaudeTagBundleCredentialOAuth2AuthorizationCodeAuth object`

      A credential of the type `oauth2_authorization_code`, which is managed in claude.ai.

      - `type: "oauth2_authorization_code"`

    - `BetaClaudeTagBundleCredentialOAuth2ClientCredentialsAuth object`

      A credential of the type `oauth2_client_credentials`, which is managed in claude.ai.

      - `type: "oauth2_client_credentials"`

    - `BetaClaudeTagBundleCredentialOAuth2JWTBearerAuth object`

      An access token that Claude Tag gets with a signed JWT (RFC 7523).

      - `type: "oauth2_jwt_bearer"`

      - `audience: string`

        The JWT's `aud` claim.

      - `issuer: string`

        The JWT's `iss` claim.

      - `jwt_lifetime_seconds: number`

        How many seconds each JWT is valid.

        format: int32

      - `scope: string or null`

        The JWT's `scope` claim. Null when it has none.

      - `subject: string or null`

        The JWT's `sub` claim. Null when it has none.

      - `token_endpoint: string`

        The URL that exchanges the JWT for an access token.

    - `BetaClaudeTagBundleCredentialGCPIAPAuth object`

      A credential of the type `gcp_iap`, which is managed in claude.ai.

      - `type: "gcp_iap"`

  - `bundle_id: string`

    The Bundle's identifier. Starts with `capp_`.

  - `created_at: string`

    Time the credential was created.

    format: date-time

  - `display_name: string`

    The credential's name. Always set.

  - `last_used_at: string or null`

    Time the credential was last sent. Null when it has never been sent. This value can lag behind the most recent use.

    format: date-time

  - `path_prefixes: array of string or null`

    The path prefixes the credential is sent to. Empty when every path is allowed. Null when `read_only` is true.

  - `read_only: boolean`

    True when this API cannot update or delete the credential. Change such a credential in claude.ai instead.

  - `updated_at: string`

    Time of the last change to the credential.

    format: date-time

### Errors

Any method can also return the general [HTTP errors](https://platform.claude.com/docs/en/api/errors?sdk=http).

Each code below is the value of `error.details.error_code` in the response body.

- `api_key_scope_missing` (HTTP status 403)

  The API key lacks the scope the request needs: `read:claude_tag` for a read, `write:claude_tag` for a change.

- `claude_tag_writes_not_enabled` (HTTP status 403)

  Changes through the Claude Tag API are not enabled for the organization.

- `compliance_configuration_restricted` (HTTP status 403)

  The organization's compliance configuration does not let Claude Tag store anything new.

- `organization_level_scoped_api_key_required` (HTTP status 403)

  The request did not authenticate with a scoped API key that is bound at the organization level.

### Example

```bash
curl https://api.anthropic.com/v1/organizations/claude_tag/bundles/$BUNDLE_ID/credentials/$CREDENTIAL_ID \
    -H 'anthropic-version: 2026-10-21' \
    -H 'anthropic-beta: experimental-claude-tag-2026-10-21' \
    -H "Authorization: Bearer $ANTHROPIC_API_KEY"
```

#### Response (200)

```json
{
  "id": "apc_01SvpyRQK3nN6eH9uhRA7n1q",
  "allowed_hosts": [
    "api.example.com"
  ],
  "auth": {
    "headers": [
      {
        "name": "Authorization"
      }
    ],
    "type": "bearer"
  },
  "bundle_id": "capp_011CZkZjLP1cWxj5EtMmdgbq",
  "created_at": "2026-12-09T18:00:00Z",
  "display_name": "Internal billing API",
  "last_used_at": null,
  "path_prefixes": [
    "/api/v1/"
  ],
  "read_only": false,
  "type": "bundle_credential",
  "updated_at": "2026-12-09T18:00:00Z"
}
```
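
A script can read `read_only` from this response before it tries an update or a delete. A minimal sketch, assuming the key `read_only` appears once in the body; the functions `get_credential` and `is_editable` are hypothetical.

```bash
# Hypothetical helper: print the JSON for credential $1.
get_credential() {
  curl -sS --fail \
      "https://api.anthropic.com/v1/organizations/claude_tag/bundles/$BUNDLE_ID/credentials/$1" \
      -H 'anthropic-version: 2026-10-21' \
      -H 'anthropic-beta: experimental-claude-tag-2026-10-21' \
      -H "Authorization: Bearer $ANTHROPIC_API_KEY"
}

# Hypothetical helper: return 0 when read_only is false, 1 when it is not,
# and 2 when the request fails. Assumes the key appears once in the body.
is_editable() {
  body=$(get_credential "$1") || return 2
  printf '%s\n' "$body" | grep -Eq '"read_only"[[:space:]]*:[[:space:]]*false'
}
```

Matching on `false` rather than `true` means an unexpected body is treated as not editable. A `false` value does not guarantee that a change succeeds, since the Bundle or the organization can still refuse it.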

## Update Bundle Credential

**POST** `/v1/organizations/claude_tag/bundles/{bundle_id}/credentials/{credential_id}`

Change a credential of a Bundle. The credential keeps its identifier, and any field you leave out is unchanged. If any field is refused, no field is stored.

You must include the secret if the update changes a setting in `auth` or lets the credential match requests that it did not match before. A credential whose `read_only` is true can be changed only in claude.ai.
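
For `path_prefixes`, an update matches new requests when some new prefix does not start with any old prefix. The sketch below checks that one case; changes to `allowed_hosts` or `auth` need their own checks. The function `widens_paths` is hypothetical. It assumes plain string-prefix matching and prefixes without whitespace, and the service makes the final decision.

```bash
# Hypothetical helper: succeed when the new prefixes ($2) match a path that the
# old prefixes ($1) did not. Both are space-separated; empty allows every path.
# Assumes plain string-prefix matching and no whitespace inside a prefix.
widens_paths() (
  set -f                               # no filename expansion in this subshell
  if [ -z "$1" ]; then return 1; fi    # every path was already allowed
  if [ -z "$2" ]; then return 0; fi    # a restricted list now allows every path
  for new in $2; do
    covered=no
    for old in $1; do
      case "$new" in
        "$old"*) covered=yes ;;        # paths under $new were already matched
      esac
    done
    if [ "$covered" = no ]; then return 0; fi
  done
  return 1
)
```

Under these assumptions, moving from `/api/v1/` to `/api/` widens the match and needs the secret, while moving to `/api/v1/invoices/` only narrows it.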

### Path parameters

- `bundle_id: string`

  The Bundle's identifier, starting with `capp_`.

- `credential_id: string`

  The credential's identifier, starting with `apc_`.

### Headers

- `"anthropic-version": optional string`

  The version of the Claude API you want to use.

  Read more about versioning and our version history [here](https://platform.claude.com/docs/en/api/versioning?sdk=http).

- `"anthropic-beta": optional array of AnthropicBeta`

  This endpoint is in beta: requests must send `experimental-claude-tag-2026-10-21` in this header.

  - `string`

  - `"computer-use-2024-10-22"`

  - `"computer-use-2025-01-24"`

  - `"output-128k-2025-02-19"`

  - `"mcp-client-2025-04-04"`

  - `"mcp-client-2025-11-20"`

  - `"dev-full-thinking-2025-05-14"`

  - `"interleaved-thinking-2025-05-14"`

  - `"code-execution-2025-05-22"`

  - `"context-1m-2025-08-07"`

  - `"context-management-2025-06-27"`

  - `"model-context-window-exceeded-2025-08-26"`

  - `"fast-mode-2026-02-01"`

  - `"output-300k-2026-03-24"`

  - `"user-profiles-2026-03-24"`

  - `"user-profiles-2026-08-18"`

  - `"user-profiles-2026-09-04"`

  - `"advisor-tool-2026-03-01"`

  - `"managed-agents-2026-04-01"`

  - `"dreaming-2026-04-21"`

  - `"thinking-token-count-2026-05-13"`

  - `"server-side-fallback-2026-06-01"`

  - `"server-side-fallback-2026-07-01"`

  - `"fallback-credit-2026-06-01"`

  - `"fallback-credit-2026-07-01"`

  - `"agent-memory-2026-07-22"`

  - `"mid-conversation-tool-changes-2026-07-01"`

  - `"compact-2026-01-12"`

  - `"computer-use-2025-11-24"`

  - `"mcp-tunnels-2026-06-22"`

  - `"structured-outputs-2025-11-13"`

  - `"task-budgets-2026-03-13"`

  - `"thinking-display-updates-2026-08-18"`

  - `"mid-conversation-output-config-2026-07-01"`

  - `"thinking-binding-controls-2026-08-01"`

  - `"mid-conversation-system-clear-at-2026-08-21"`

  - `"compact-2026-09-04"`

  - `"inline-tools-2026-09-15"`

  - `"mcp-client-2026-09-15"`

  - `"ce-plugins-2026-09-01"`

  - `"spend-limit-reads-2026-09-26"`

  - `"telemetry-destinations-2026-08-11"`

  - `"webhooks-2026-10-07"`

  - `"admin-user-sign-out-2026-10-08"`

  - `"message-threads-2026-08-12"`

  - `"analytics-usage-cost-2026-08-24"`

  - `"experimental-claude-tag-2026-10-21"`

  - `"admin-ip-allowlist-2026-10-22"`

  - `"ce-claude-code-managed-settings-2026-10-06"`

  - `"ce-connectors-2026-09-16"`

  - `"ce-project-tags-2026-10-09"`

  - `"efs-2026-10-01"`

  - `"google-managed-data-controls-2026-09-01"`

  - `"mcp-client-2026-11-21"`

  - `"platform-efs-attestation-2026-11-05"`

  - `"resumption-2026-10-08"`

  - `"thinking-display-titles-2026-12-01"`

  - `"user-profiles-billing-2026-10-01"`

### Body parameters

- `allowed_hosts: optional array of string`

  The complete list of hosts to send the credential to, 1 to 100 entries. It replaces the current list. An entry is a hostname, or `*.` followed by a domain.

- `auth: optional BetaClaudeTagBundleCredentialAuthUpdate`

  How the credential authenticates. Its `type` must match the credential's current type. For `bearer` and `basic`, the value you send replaces the whole `auth` object. For `gcp_service_account_key` and `oauth2_jwt_bearer`, a field left out is unchanged.

  - `BetaClaudeTagBundleCredentialBearerAuthParam object`

    Send fixed headers. Each replaces a header of the same name that the session sent.

    - `type: "bearer"`

    - `headers: array of BetaClaudeTagBundleCredentialHeaderParam`

      The headers to send, 1 to 16.

      - `name: string`

        An HTTP header name, up to 128 bytes.

      - `value: string`

        The header's whole value, including any scheme, as in `Bearer sk_...`. Up to 8,192 bytes. Never returned.

  - `BetaClaudeTagBundleCredentialBasicAuthParam object`

    Send a username and password by HTTP Basic authentication.

    - `type: "basic"`

    - `password: string`

      The password, up to 8,192 bytes. It can be empty. Never returned.

    - `username: string`

      The username, 1 to 512 bytes. Never returned.

  - `BetaClaudeTagBundleCredentialGCPServiceAccountKeyAuthUpdate object`

    Send an access token that Claude Tag gets with a Google Cloud service-account key. A field left out is unchanged.

    - `type: "gcp_service_account_key"`

    - `key: optional string`

      The JSON key file of a Google Cloud service account. Required when the update changes another field of `auth` or lets the credential match requests that it did not match before. Never returned.

    - `scope: optional string`

      One or more OAuth scopes, separated by spaces.

    - `subject: optional string or null`

      The email address of the Google Workspace user to act as. When null, the credential acts as the service account itself.

  - `BetaClaudeTagBundleCredentialOAuth2JWTBearerAuthUpdate object`

    Send an access token that Claude Tag gets with a signed JWT (RFC 7523). A field left out is unchanged.

    - `type: "oauth2_jwt_bearer"`

    - `audience: optional string`

      The JWT's `aud` claim.

    - `issuer: optional string`

      The JWT's `iss` claim.

    - `jwt_lifetime_seconds: optional number or null`

      How many seconds each JWT is valid, 1 to 3,600. Null resets it to 300.

      format: int32

    - `private_key: optional string`

      An unencrypted RSA private key in PEM format. Required when the update changes another field of `auth` or lets the credential match requests that it did not match before. A new key sent alone keeps the current `token_endpoint`, so check that URL first. Never returned.

    - `scope: optional string or null`

      The JWT's `scope` claim. Null sends none.

    - `subject: optional string or null`

      The JWT's `sub` claim. Null sends none.

    - `token_endpoint: optional string`

      The HTTPS URL that exchanges the JWT for an access token.

- `display_name: optional string`

  A single-line name, up to 255 characters.

- `path_prefixes: optional array of string or null`

  The complete list of path prefixes to send the credential to. It replaces the current list. Up to 8 entries of up to 128 bytes, each starting with `/`. Null or an empty list allows every path.
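
One refused field rejects the whole update, so it can help to check the `path_prefixes` limits before sending. This is a rough client-side sketch: `check_path_prefixes` is a hypothetical name, and the API may apply further checks that are not modeled here.

```bash
# Hypothetical helper: check path_prefixes against the documented limits.
# Assumption: only the entry count, leading slash, and byte length are checked.
check_path_prefixes() {
  local prefix bytes
  if [ "$#" -gt 8 ]; then
    echo "more than 8 entries" >&2
    return 1
  fi
  for prefix in "$@"; do
    case "$prefix" in
      /*) ;;
      *) echo "does not start with /: $prefix" >&2; return 1 ;;
    esac
    # wc -c counts bytes, not characters.
    bytes=$(( $(printf '%s' "$prefix" | wc -c) ))
    if [ "$bytes" -gt 128 ]; then
      echo "longer than 128 bytes: $prefix" >&2
      return 1
    fi
  done
  return 0
}
```

A call with no arguments passes, since an empty list is valid. Clearing an existing list allows every path, so that update would likely need the secret as well.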

### Returns

- `BetaClaudeTagBundleCredential object`

  A secret a Bundle holds for an outside service. Claude Tag adds it to the requests that a session sends to that service, and does not give it to the session.

  - `type: "bundle_credential"`

  - `id: string`

    The credential's identifier. Starts with `apc_`.

  - `allowed_hosts: array of string`

    The hosts the credential is sent to. An entry is a hostname, or `*.` followed by a domain, which covers the hosts under that domain and not the domain itself. Never empty.

  - `auth: BetaClaudeTagBundleCredentialAuth`

    How the credential authenticates.

    - `BetaClaudeTagBundleCredentialBearerAuth object`

      The credential sends fixed headers.

      - `type: "bearer"`

      - `headers: array of BetaClaudeTagBundleCredentialHeader`

        The headers it sends. Their values are never returned.

        - `name: string`

          The header's name.

    - `BetaClaudeTagBundleCredentialBasicAuth object`

      The credential sends a username and password by HTTP Basic authentication. Neither is returned.

      - `type: "basic"`

    - `BetaClaudeTagBundleCredentialAnthropicOIDCAuth object`

      A credential of the type `anthropic_oidc`, which is managed in claude.ai.

      - `type: "anthropic_oidc"`

    - `BetaClaudeTagBundleCredentialAWSSigV4Auth object`

      A credential of the type `aws_sigv4`, which is managed in claude.ai.

      - `type: "aws_sigv4"`

    - `BetaClaudeTagBundleCredentialBodyParamAuth object`

      A credential of the type `body_param`, which is managed in claude.ai.

      - `type: "body_param"`

    - `BetaClaudeTagBundleCredentialGCPServiceAccountKeyAuth object`

      An access token that Claude Tag gets with a Google Cloud service-account key.

      - `type: "gcp_service_account_key"`

      - `scope: string`

        The scope of its access tokens.

      - `subject: string or null`

        The email address of the Google Workspace user it acts as. Null when it acts as the service account.

    - `BetaClaudeTagBundleCredentialMCPOAuthAuth object`

      A credential of the type `mcp_oauth`, which is managed in claude.ai.

      - `type: "mcp_oauth"`

    - `BetaClaudeTagBundleCredentialOAuth2AuthorizationCodeAuth object`

      A credential of the type `oauth2_authorization_code`, which is managed in claude.ai.

      - `type: "oauth2_authorization_code"`

    - `BetaClaudeTagBundleCredentialOAuth2ClientCredentialsAuth object`

      A credential of the type `oauth2_client_credentials`, which is managed in claude.ai.

      - `type: "oauth2_client_credentials"`

    - `BetaClaudeTagBundleCredentialOAuth2JWTBearerAuth object`

      An access token that Claude Tag gets with a signed JWT (RFC 7523).

      - `type: "oauth2_jwt_bearer"`

      - `audience: string`

        The JWT's `aud` claim.

      - `issuer: string`

        The JWT's `iss` claim.

      - `jwt_lifetime_seconds: number`

        How many seconds each JWT is valid.

        format: int32

      - `scope: string or null`

        The JWT's `scope` claim. Null when it has none.

      - `subject: string or null`

        The JWT's `sub` claim. Null when it has none.

      - `token_endpoint: string`

        The URL that exchanges the JWT for an access token.

    - `BetaClaudeTagBundleCredentialGCPIAPAuth object`

      A credential of the type `gcp_iap`, which is managed in claude.ai.

      - `type: "gcp_iap"`

  - `bundle_id: string`

    The Bundle's identifier. Starts with `capp_`.

  - `created_at: string`

    Time the credential was created.

    format: date-time

  - `display_name: string`

    The credential's name. Always set.

  - `last_used_at: string or null`

    Time the credential was last sent. Null if it has never been sent. The value can lag behind the most recent use.

    format: date-time

  - `path_prefixes: array of string or null`

    The path prefixes the credential is sent to. Empty when every path is allowed. Null when `read_only` is true.

  - `read_only: boolean`

    True when this API cannot update or delete the credential. Such a credential is changed in claude.ai.

  - `updated_at: string`

    Time of the last change to the credential.

    format: date-time
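
Together, `allowed_hosts` and `path_prefixes` describe which requests receive the credential. The sketch below models that rule locally and is not the service's matcher. The names `host_allowed` and `path_allowed` are hypothetical. A `*.` entry covers subdomains at any depth, and a prefix matches every path that starts with that text.

```bash
# Hypothetical helper: host_allowed HOST ENTRY...
# "*." covers subdomains at any depth.
host_allowed() {
  local host entry domain
  host=$1
  shift
  for entry in "$@"; do
    case "$entry" in
      '*.'*)
        # Drop the leading "*." and require a label before the domain,
        # so the bare domain does not match.
        domain=${entry#??}
        case "$host" in ?*."$domain") return 0 ;; esac
        ;;
      *)
        if [ "$host" = "$entry" ]; then return 0; fi
        ;;
    esac
  done
  return 1
}

# Hypothetical helper: path_allowed PATH PREFIX...
# Each prefix is compared as a literal string prefix.
path_allowed() {
  local request_path prefix
  request_path=$1
  shift
  # An empty list allows every path.
  if [ "$#" -eq 0 ]; then return 0; fi
  for prefix in "$@"; do
    case "$request_path" in "$prefix"*) return 0 ;; esac
  done
  return 1
}
```

Under these rules, `host_allowed api.example.com '*.example.com'` succeeds and `host_allowed example.com '*.example.com'` fails. A read-only credential returns null for `path_prefixes`, so its path rule cannot be checked this way.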

### Errors

Any method can also return the general [HTTP errors](https://platform.claude.com/docs/en/api/errors?sdk=http).

Each code below is the value of `error.details.error_code` in the response body.

- `bundle_attachment_not_supported` (HTTP status 400)

  The Bundle has an attachment this API does not support editing, so the Bundle can be changed only in claude.ai.

- `bundle_on_call` (HTTP status 400)

  The Bundle is managed in claude.ai and cannot be changed through the API.

- `cmek_not_ruled_out` (HTTP status 400)

  The request is not supported for an organization that may use customer-managed encryption keys.

- `cmek_operation_unsupported` (HTTP status 400)

  The request is not supported for an organization that uses customer-managed encryption keys.

- `credential_auth_required` (HTTP status 400)

  The update leaves the secret out, but it changes a setting in `auth` or lets the credential match a request that it did not match before.

- `credential_host_not_allowed` (HTTP status 400)

  The request includes a host that no credential may reach.

- `credential_host_restricted` (HTTP status 400)

  The organization has a network rule that blocks requests to a host in the request or requires approval for them.

- `credential_limit_exceeded` (HTTP status 400)

  The Bundle already holds the maximum number of credentials. Only a create request returns this code.

- `credential_read_only` (HTTP status 400)

  The credential is read-only and can be changed only in claude.ai.

- `api_key_scope_missing` (HTTP status 403)

  The API key lacks the scope the request needs: `read:claude_tag` for a read, `write:claude_tag` for a change.

- `claude_tag_writes_not_enabled` (HTTP status 403)

  Changes through the Claude Tag API are not enabled for the organization.

- `compliance_configuration_restricted` (HTTP status 403)

  The organization's compliance configuration does not let Claude Tag store anything new.

- `organization_level_scoped_api_key_required` (HTTP status 403)

  The request was not authenticated with a scoped API key that is bound at the organization level.

- `remote_sessions_not_enabled` (HTTP status 403)

  Remote sessions are not enabled for the organization.

- `credential_already_exists` (HTTP status 409)

  Another credential of the Bundle has the same `allowed_hosts` and `path_prefixes`.

- `credential_host_in_use` (HTTP status 409)

  `allowed_hosts` covers a host that a read-only credential of the Bundle also covers.

- `slack_channel_set_up_settings_conflict` (HTTP status 409)

  The request set up the channel, and something else then changed or removed it. None of `settings` was stored.
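
Several codes share an HTTP status, so a script usually branches on `error.details.error_code` rather than on the status. One possible mapping is sketched here. The name `update_hint` and the hint wording are hypothetical, and only a few codes are covered.

```bash
# Hypothetical helper: suggest a next step for an update error code.
# Assumption: codes not listed here are handled by a person.
update_hint() {
  case "$1" in
    credential_auth_required)
      echo "resend with the secret in auth" ;;
    credential_read_only|bundle_on_call|bundle_attachment_not_supported)
      echo "make the change in claude.ai" ;;
    api_key_scope_missing)
      echo "use a key with write:claude_tag" ;;
    credential_already_exists)
      echo "change allowed_hosts or path_prefixes" ;;
    credential_host_in_use)
      echo "change allowed_hosts" ;;
    *)
      echo "unhandled code: $1" ;;
  esac
}
```

With the response body saved to a hypothetical `response.json` and `jq` installed, a call could look like `update_hint "$(jq -r '.error.details.error_code // empty' response.json)"`.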

### Example

```bash
curl "https://api.anthropic.com/v1/organizations/claude_tag/bundles/$BUNDLE_ID/credentials/$CREDENTIAL_ID" \
    -H 'Content-Type: application/json' \
    -H 'anthropic-version: 2026-10-21' \
    -H 'anthropic-beta: experimental-claude-tag-2026-10-21' \
    -H "Authorization: Bearer $ANTHROPIC_API_KEY" \
    -d '{
          "display_name": "Internal billing API"
        }'
```

#### Response (200)

```json
{
  "id": "apc_01SvpyRQK3nN6eH9uhRA7n1q",
  "allowed_hosts": [
    "api.example.com"
  ],
  "auth": {
    "headers": [
      {
        "name": "Authorization"
      }
    ],
    "type": "bearer"
  },
  "bundle_id": "capp_011CZkZjLP1cWxj5EtMmdgbq",
  "created_at": "2026-12-09T18:00:00Z",
  "display_name": "Internal billing API",
  "last_used_at": null,
  "path_prefixes": [
    "/api/v1/"
  ],
  "read_only": false,
  "type": "bundle_credential",
  "updated_at": "2026-12-09T18:00:00Z"
}
```
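
An update that only narrows what the credential matches should not need the secret. As a sketch, assume the credential currently has `path_prefixes` set to `["/api/v1/"]`, as in the response above. The function name `narrow_path_prefixes` and the prefix `/api/v1/invoices/` are hypothetical.

```bash
# Hypothetical helper: restrict a credential to a narrower path.
# Arguments: bundle ID, credential ID.
# Assumption: the current prefix is /api/v1/, so the new prefix matches no new request.
narrow_path_prefixes() {
  curl -sS "https://api.anthropic.com/v1/organizations/claude_tag/bundles/$1/credentials/$2" \
      -H 'Content-Type: application/json' \
      -H 'anthropic-version: 2026-10-21' \
      -H 'anthropic-beta: experimental-claude-tag-2026-10-21' \
      -H "Authorization: Bearer $ANTHROPIC_API_KEY" \
      -d '{"path_prefixes": ["/api/v1/invoices/"]}'
}
```

The body has no `auth`, so the stored secret and every other field stay unchanged.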

## Delete Bundle Credential

**DELETE** `/v1/organizations/claude_tag/bundles/{bundle_id}/credentials/{credential_id}`

Delete a credential and remove the host access it granted. Claude Tag stops sending it within about a minute. Deleting the credential does not revoke the secret at the outside service. You cannot undo a deletion.
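
Because the secret stays valid at the service, a cleanup script may want to confirm the deletion and then prompt for revocation. A minimal sketch follows. The name `delete_credential` and its messages are hypothetical, and it assumes that HTTP status 200 is the only success case.

```bash
# Hypothetical helper: delete a credential and remind the caller to revoke the secret.
# Arguments: bundle ID, credential ID.
# Assumption: HTTP status 200 is the only success case.
delete_credential() {
  local http_status
  # Discard the body and keep only the HTTP status code.
  http_status=$(curl -sS -o /dev/null -w '%{http_code}' -X DELETE \
      "https://api.anthropic.com/v1/organizations/claude_tag/bundles/$1/credentials/$2" \
      -H 'anthropic-version: 2026-10-21' \
      -H 'anthropic-beta: experimental-claude-tag-2026-10-21' \
      -H "Authorization: Bearer $ANTHROPIC_API_KEY") || return 1
  if [ "$http_status" != 200 ]; then
    echo "delete failed with HTTP status $http_status" >&2
    return 1
  fi
  echo "Deleted $2. Revoke the secret at the service."
}
```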

### Path parameters

- `bundle_id: string`

  The Bundle's identifier, starting with `capp_`.

- `credential_id: string`

  The credential's identifier, starting with `apc_`.

### Headers

- `"anthropic-version": optional string`

  The version of the Claude API you want to use.

  Read more about versioning and our version history [here](https://platform.claude.com/docs/en/api/versioning?sdk=http).

- `"anthropic-beta": optional array of AnthropicBeta`

  This endpoint is in beta: requests must send `experimental-claude-tag-2026-10-21` in this header.

  - `string`

  - `"computer-use-2024-10-22"`

  - `"computer-use-2025-01-24"`

  - `"output-128k-2025-02-19"`

  - `"mcp-client-2025-04-04"`

  - `"mcp-client-2025-11-20"`

  - `"dev-full-thinking-2025-05-14"`

  - `"interleaved-thinking-2025-05-14"`

  - `"code-execution-2025-05-22"`

  - `"context-1m-2025-08-07"`

  - `"context-management-2025-06-27"`

  - `"model-context-window-exceeded-2025-08-26"`

  - `"fast-mode-2026-02-01"`

  - `"output-300k-2026-03-24"`

  - `"user-profiles-2026-03-24"`

  - `"user-profiles-2026-08-18"`

  - `"user-profiles-2026-09-04"`

  - `"advisor-tool-2026-03-01"`

  - `"managed-agents-2026-04-01"`

  - `"dreaming-2026-04-21"`

  - `"thinking-token-count-2026-05-13"`

  - `"server-side-fallback-2026-06-01"`

  - `"server-side-fallback-2026-07-01"`

  - `"fallback-credit-2026-06-01"`

  - `"fallback-credit-2026-07-01"`

  - `"agent-memory-2026-07-22"`

  - `"mid-conversation-tool-changes-2026-07-01"`

  - `"compact-2026-01-12"`

  - `"computer-use-2025-11-24"`

  - `"mcp-tunnels-2026-06-22"`

  - `"structured-outputs-2025-11-13"`

  - `"task-budgets-2026-03-13"`

  - `"thinking-display-updates-2026-08-18"`

  - `"mid-conversation-output-config-2026-07-01"`

  - `"thinking-binding-controls-2026-08-01"`

  - `"mid-conversation-system-clear-at-2026-08-21"`

  - `"compact-2026-09-04"`

  - `"inline-tools-2026-09-15"`

  - `"mcp-client-2026-09-15"`

  - `"ce-plugins-2026-09-01"`

  - `"spend-limit-reads-2026-09-26"`

  - `"telemetry-destinations-2026-08-11"`

  - `"webhooks-2026-10-07"`

  - `"admin-user-sign-out-2026-10-08"`

  - `"message-threads-2026-08-12"`

  - `"analytics-usage-cost-2026-08-24"`

  - `"experimental-claude-tag-2026-10-21"`

  - `"admin-ip-allowlist-2026-10-22"`

  - `"ce-claude-code-managed-settings-2026-10-06"`

  - `"ce-connectors-2026-09-16"`

  - `"ce-project-tags-2026-10-09"`

  - `"efs-2026-10-01"`

  - `"google-managed-data-controls-2026-09-01"`

  - `"mcp-client-2026-11-21"`

  - `"platform-efs-attestation-2026-11-05"`

  - `"resumption-2026-10-08"`

  - `"thinking-display-titles-2026-12-01"`

  - `"user-profiles-billing-2026-10-01"`

### Returns

- `BetaClaudeTagDeletedBundleCredential object`

  Confirms that a credential was deleted.

  - `type: "bundle_credential_deleted"`

  - `bundle_credential_id: string`

    The identifier the credential had.

### Errors

Any method can also return the general [HTTP errors](https://platform.claude.com/docs/en/api/errors?sdk=http).

Each code below is the value of `error.details.error_code` in the response body.

- `bundle_attachment_not_supported` (HTTP status 400)

  The Bundle has an attachment this API does not support editing, so the Bundle can be changed only in claude.ai.

- `bundle_on_call` (HTTP status 400)

  The Bundle is managed in claude.ai and cannot be changed through the API.

- `credential_read_only` (HTTP status 400)

  The credential is read-only and can be changed only in claude.ai.

- `api_key_scope_missing` (HTTP status 403)

  The API key lacks the scope the request needs: `read:claude_tag` for a read, `write:claude_tag` for a change.

- `claude_tag_credentials_not_enabled` (HTTP status 403)

  Bundle Credentials are not enabled for the organization. An organization owner can delete the credential in claude.ai.

- `claude_tag_writes_not_enabled` (HTTP status 403)

  Changes through the Claude Tag API are not enabled for the organization.

- `compliance_configuration_restricted` (HTTP status 403)

  The organization's compliance configuration does not let Claude Tag store anything new.

- `organization_level_scoped_api_key_required` (HTTP status 403)

  The request was not authenticated with a scoped API key that is bound at the organization level.

- `slack_channel_set_up_settings_conflict` (HTTP status 409)

  The request set up the channel, and something else then changed or removed it. None of `settings` was stored.

### Example

```bash
curl "https://api.anthropic.com/v1/organizations/claude_tag/bundles/$BUNDLE_ID/credentials/$CREDENTIAL_ID" \
    -X DELETE \
    -H 'anthropic-version: 2026-10-21' \
    -H 'anthropic-beta: experimental-claude-tag-2026-10-21' \
    -H "Authorization: Bearer $ANTHROPIC_API_KEY"
```

#### Response (200)

```json
{
  "bundle_credential_id": "bundle_credential_id",
  "type": "bundle_credential_deleted"
}
```

## Domain types

### Beta Claude Tag Bundle Credential

- `BetaClaudeTagBundleCredential object`

  A secret a Bundle holds for an outside service. Claude Tag adds it to the requests that a session sends to that service, and does not give it to the session.

  - `type: "bundle_credential"`

  - `id: string`

    The credential's identifier. Starts with `apc_`.

  - `allowed_hosts: array of string`

    The hosts the credential is sent to. An entry is a hostname, or `*.` followed by a domain, which covers the hosts under that domain and not the domain itself. Never empty.

  - `auth: BetaClaudeTagBundleCredentialAuth`

    How the credential authenticates.

    - `BetaClaudeTagBundleCredentialBearerAuth object`

      The credential sends fixed headers.

      - `type: "bearer"`

      - `headers: array of BetaClaudeTagBundleCredentialHeader`

        The headers it sends. Their values are never returned.

        - `name: string`

          The header's name.

    - `BetaClaudeTagBundleCredentialBasicAuth object`

      The credential sends a username and password by HTTP Basic authentication. Neither is returned.

      - `type: "basic"`

    - `BetaClaudeTagBundleCredentialAnthropicOIDCAuth object`

      A credential of the type `anthropic_oidc`, which is managed in claude.ai.

      - `type: "anthropic_oidc"`

    - `BetaClaudeTagBundleCredentialAWSSigV4Auth object`

      A credential of the type `aws_sigv4`, which is managed in claude.ai.

      - `type: "aws_sigv4"`

    - `BetaClaudeTagBundleCredentialBodyParamAuth object`

      A credential of the type `body_param`, which is managed in claude.ai.

      - `type: "body_param"`

    - `BetaClaudeTagBundleCredentialGCPServiceAccountKeyAuth object`

      An access token that Claude Tag gets with a Google Cloud service-account key.

      - `type: "gcp_service_account_key"`

      - `scope: string`

        The scope of its access tokens.

      - `subject: string or null`

        The email address of the Google Workspace user it acts as. Null when it acts as the service account.

    - `BetaClaudeTagBundleCredentialMCPOAuthAuth object`

      A credential of the type `mcp_oauth`, which is managed in claude.ai.

      - `type: "mcp_oauth"`

    - `BetaClaudeTagBundleCredentialOAuth2AuthorizationCodeAuth object`

      A credential of the type `oauth2_authorization_code`, which is managed in claude.ai.

      - `type: "oauth2_authorization_code"`

    - `BetaClaudeTagBundleCredentialOAuth2ClientCredentialsAuth object`

      A credential of the type `oauth2_client_credentials`, which is managed in claude.ai.

      - `type: "oauth2_client_credentials"`

    - `BetaClaudeTagBundleCredentialOAuth2JWTBearerAuth object`

      An access token that Claude Tag gets with a signed JWT (RFC 7523).

      - `type: "oauth2_jwt_bearer"`

      - `audience: string`

        The JWT's `aud` claim.

      - `issuer: string`

        The JWT's `iss` claim.

      - `jwt_lifetime_seconds: number`

        How many seconds each JWT is valid.

        format: int32

      - `scope: string or null`

        The JWT's `scope` claim. Null when it has none.

      - `subject: string or null`

        The JWT's `sub` claim. Null when it has none.

      - `token_endpoint: string`

        The URL that exchanges the JWT for an access token.

    - `BetaClaudeTagBundleCredentialGCPIAPAuth object`

      A credential of the type `gcp_iap`, which is managed in claude.ai.

      - `type: "gcp_iap"`

  - `bundle_id: string`

    The Bundle's identifier. Starts with `capp_`.

  - `created_at: string`

    Time the credential was created.

    format: date-time

  - `display_name: string`

    The credential's name. Always set.

  - `last_used_at: string or null`

    Time the credential was last sent. Null if it has never been sent. The value can lag behind the most recent use.

    format: date-time

  - `path_prefixes: array of string or null`

    The path prefixes the credential is sent to. Empty when every path is allowed. Null when `read_only` is true.

  - `read_only: boolean`

    True when this API cannot update or delete the credential. Such a credential is changed in claude.ai.

  - `updated_at: string`

    Time of the last change to the credential.

    format: date-time

### Beta Claude Tag Bundle Credential Anthropic OIDC Auth

- `BetaClaudeTagBundleCredentialAnthropicOIDCAuth object`

  A credential of the type `anthropic_oidc`, which is managed in claude.ai.

  - `type: "anthropic_oidc"`

### Beta Claude Tag Bundle Credential Auth

- `BetaClaudeTagBundleCredentialAuth = BetaClaudeTagBundleCredentialBearerAuth or BetaClaudeTagBundleCredentialBasicAuth or BetaClaudeTagBundleCredentialAnthropicOIDCAuth or 8 more`

  How a credential authenticates. A response can have a type that is not listed here.

  - `BetaClaudeTagBundleCredentialBearerAuth object`

    The credential sends fixed headers.

    - `type: "bearer"`

    - `headers: array of BetaClaudeTagBundleCredentialHeader`

      The headers it sends. Their values are never returned.

      - `name: string`

        The header's name.

  - `BetaClaudeTagBundleCredentialBasicAuth object`

    The credential sends a username and password by HTTP Basic authentication. Neither is returned.

    - `type: "basic"`

  - `BetaClaudeTagBundleCredentialAnthropicOIDCAuth object`

    A credential of the type `anthropic_oidc`, which is managed in claude.ai.

    - `type: "anthropic_oidc"`

  - `BetaClaudeTagBundleCredentialAWSSigV4Auth object`

    A credential of the type `aws_sigv4`, which is managed in claude.ai.

    - `type: "aws_sigv4"`

  - `BetaClaudeTagBundleCredentialBodyParamAuth object`

    A credential of the type `body_param`, which is managed in claude.ai.

    - `type: "body_param"`

  - `BetaClaudeTagBundleCredentialGCPServiceAccountKeyAuth object`

    An access token that Claude Tag gets with a Google Cloud service-account key.

    - `type: "gcp_service_account_key"`

    - `scope: string`

      The scope of its access tokens.

    - `subject: string or null`

      The email address of the Google Workspace user it acts as. Null when it acts as the service account.

  - `BetaClaudeTagBundleCredentialMCPOAuthAuth object`

    A credential of the type `mcp_oauth`, which is managed in claude.ai.

    - `type: "mcp_oauth"`

  - `BetaClaudeTagBundleCredentialOAuth2AuthorizationCodeAuth object`

    A credential of the type `oauth2_authorization_code`, which is managed in claude.ai.

    - `type: "oauth2_authorization_code"`

  - `BetaClaudeTagBundleCredentialOAuth2ClientCredentialsAuth object`

    A credential of the type `oauth2_client_credentials`, which is managed in claude.ai.

    - `type: "oauth2_client_credentials"`

  - `BetaClaudeTagBundleCredentialOAuth2JWTBearerAuth object`

    An access token that Claude Tag gets with a signed JWT (RFC 7523).

    - `type: "oauth2_jwt_bearer"`

    - `audience: string`

      The JWT's `aud` claim.

    - `issuer: string`

      The JWT's `iss` claim.

    - `jwt_lifetime_seconds: number`

      How many seconds each JWT is valid.

      format: int32

    - `scope: string or null`

      The JWT's `scope` claim. Null when it has none.

    - `subject: string or null`

      The JWT's `sub` claim. Null when it has none.

    - `token_endpoint: string`

      The URL that exchanges the JWT for an access token.

  - `BetaClaudeTagBundleCredentialGCPIAPAuth object`

    A credential of the type `gcp_iap`, which is managed in claude.ai.

    - `type: "gcp_iap"`
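
A response can carry a `type` that is not in this list, so code that branches on it needs a default case. The sketch below groups the listed types by how an update treats their `auth`. The name `auth_update_mode` and its output labels are hypothetical.

```bash
# Hypothetical helper: classify an auth type by how an update treats it.
# Assumption: an unlisted type is reported and left alone rather than treated as an error.
auth_update_mode() {
  case "$1" in
    bearer|basic)
      echo "replace" ;;   # the whole auth object is replaced
    gcp_service_account_key|oauth2_jwt_bearer)
      echo "partial" ;;   # a field left out is unchanged
    anthropic_oidc|aws_sigv4|body_param|mcp_oauth|gcp_iap)
      echo "claude.ai" ;;
    oauth2_authorization_code|oauth2_client_credentials)
      echo "claude.ai" ;;
    *)
      echo "unknown" ;;   # a type added after this list was written
  esac
}
```

The type alone does not settle whether a change is allowed; `read_only` on the credential is the field to check for that.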

### Beta Claude Tag Bundle Credential Auth Param

- `BetaClaudeTagBundleCredentialAuthParam = BetaClaudeTagBundleCredentialBearerAuthParam or BetaClaudeTagBundleCredentialBasicAuthParam or BetaClaudeTagBundleCredentialGCPServiceAccountKeyAuthParam or BetaClaudeTagBundleCredentialOAuth2JWTBearerAuthParam`

  How the credential authenticates, with its secret.

  - `BetaClaudeTagBundleCredentialBearerAuthParam object`

    Send fixed headers. Each replaces a header of the same name that the session sent.

    - `type: "bearer"`

    - `headers: array of BetaClaudeTagBundleCredentialHeaderParam`

      The headers to send, 1 to 16.

      - `name: string`

        An HTTP header name, up to 128 bytes.

      - `value: string`

        The header's whole value, including any scheme, as in `Bearer sk_...`. Up to 8,192 bytes. Never returned.

  - `BetaClaudeTagBundleCredentialBasicAuthParam object`

    Send a username and password by HTTP Basic authentication.

    - `type: "basic"`

    - `password: string`

      The password, up to 8,192 bytes. It can be empty. Never returned.

    - `username: string`

      The username, 1 to 512 bytes. Never returned.

  - `BetaClaudeTagBundleCredentialGCPServiceAccountKeyAuthParam object`

    Send an access token that Claude Tag gets with a Google Cloud service-account key.

    - `type: "gcp_service_account_key"`

    - `key: string`

      The JSON key file of a Google Cloud service account. Never returned.

    - `scope: string`

      One or more OAuth scopes, separated by spaces.

    - `subject: optional string or null`

      The email address of the Google Workspace user to act as. When null, the credential acts as the service account itself.

  - `BetaClaudeTagBundleCredentialOAuth2JWTBearerAuthParam object`

    Send an access token that Claude Tag gets with a signed JWT (RFC 7523).

    - `type: "oauth2_jwt_bearer"`

    - `audience: string`

      The JWT's `aud` claim.

    - `issuer: string`

      The JWT's `iss` claim.

    - `private_key: string`

      An unencrypted RSA private key in PEM format. Never returned.

    - `token_endpoint: string`

      The HTTPS URL that exchanges the JWT for an access token.

    - `jwt_lifetime_seconds: optional number or null`

      How many seconds each JWT is valid, 1 to 3,600. Defaults to 300.

      format: int32

    - `scope: optional string or null`

      The JWT's `scope` claim. Null sends none.

    - `subject: optional string or null`

      The JWT's `sub` claim. Null sends none.
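
For `gcp_service_account_key`, `key` is a string, so the key file appears to be sent as escaped text rather than as a nested object. A sketch under that assumption, using `jq` 1.6 or later; the name `gcp_auth_param` is hypothetical.

```bash
# Hypothetical helper: print an auth object for gcp_service_account_key.
# Arguments: key file path, space-separated scopes, optional user email.
# Assumption: key holds the file's contents as one JSON string.
gcp_auth_param() {
  # --rawfile reads the file as text, and jq escapes it on output.
  jq -n --rawfile key "$1" --arg scope "$2" --arg subject "${3:-}" '{
    type: "gcp_service_account_key",
    key: $key,
    scope: $scope,
    subject: (if $subject == "" then null else $subject end)
  }'
}
```

For example, `gcp_auth_param key.json https://www.googleapis.com/auth/cloud-platform` leaves `subject` null. The output contains the private key, so keep it out of logs.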

### Beta Claude Tag Bundle Credential Auth Update

- `BetaClaudeTagBundleCredentialAuthUpdate = BetaClaudeTagBundleCredentialBearerAuthParam or BetaClaudeTagBundleCredentialBasicAuthParam or BetaClaudeTagBundleCredentialGCPServiceAccountKeyAuthUpdate or BetaClaudeTagBundleCredentialOAuth2JWTBearerAuthUpdate`

  How the credential authenticates.

  - `BetaClaudeTagBundleCredentialBearerAuthParam object`

    Send fixed headers. Each replaces a header of the same name that the session sent.

    - `type: "bearer"`

    - `headers: array of BetaClaudeTagBundleCredentialHeaderParam`

      The headers to send, 1 to 16.

      - `name: string`

        An HTTP header name, up to 128 bytes.

      - `value: string`

        The header's whole value, including any scheme, as in `Bearer sk_...`. Up to 8,192 bytes. Never returned.

  - `BetaClaudeTagBundleCredentialBasicAuthParam object`

    Send a username and password by HTTP Basic authentication.

    - `type: "basic"`

    - `password: string`

      The password, up to 8,192 bytes. It can be empty. Never returned.

    - `username: string`

      The username, 1 to 512 bytes. Never returned.

  - `BetaClaudeTagBundleCredentialGCPServiceAccountKeyAuthUpdate object`

    Send an access token that Claude Tag gets with a Google Cloud service-account key. A field left out is unchanged.

    - `type: "gcp_service_account_key"`

    - `key: optional string`

      The JSON key file of a Google Cloud service account. Required when the update changes another field of `auth` or lets the credential match requests that it did not match before. Never returned.

    - `scope: optional string`

      One or more OAuth scopes, separated by spaces.

    - `subject: optional string or null`

      The email address of the Google Workspace user to act as. When null, the credential acts as the service account itself.

  - `BetaClaudeTagBundleCredentialOAuth2JWTBearerAuthUpdate object`

    Send an access token that Claude Tag gets with a signed JWT (RFC 7523). A field left out is unchanged.

    - `type: "oauth2_jwt_bearer"`

    - `audience: optional string`

      The JWT's `aud` claim.

    - `issuer: optional string`

      The JWT's `iss` claim.

    - `jwt_lifetime_seconds: optional number or null`

      How many seconds each JWT is valid, 1 to 3,600. Null resets it to 300.

      format: int32

    - `private_key: optional string`

      An unencrypted RSA private key in PEM format. Required when the update changes another field of `auth` or lets the credential match requests that it did not match before. A new key sent alone keeps the current `token_endpoint`, so check that URL first. Never returned.

    - `scope: optional string or null`

      The JWT's `scope` claim. Null sends none.

    - `subject: optional string or null`

      The JWT's `sub` claim. Null sends none.

    - `token_endpoint: optional string`

      The HTTPS URL that exchanges the JWT for an access token.
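
A new `private_key` sent alone keeps the current `token_endpoint`, so a rotation script can read that URL first and stop if it is unexpected. This is a minimal sketch that assumes `jq` 1.6 or later; `claude_tag_curl` and `rotate_jwt_key` are hypothetical names.

```bash
# Hypothetical helper: call curl with the headers these endpoints use.
claude_tag_curl() {
  curl -sS "$@" \
      -H 'anthropic-version: 2026-10-21' \
      -H 'anthropic-beta: experimental-claude-tag-2026-10-21' \
      -H "Authorization: Bearer $ANTHROPIC_API_KEY"
}

# Hypothetical helper: rotate the key of an oauth2_jwt_bearer credential.
# Arguments: bundle ID, credential ID, PEM file path, expected token endpoint.
rotate_jwt_key() {
  local url current
  url="https://api.anthropic.com/v1/organizations/claude_tag/bundles/$1/credentials/$2"
  # An error response has no token_endpoint, so it also fails the comparison below.
  current=$(claude_tag_curl "$url" | jq -r '.auth.token_endpoint')
  if [ "$current" != "$4" ]; then
    echo "unexpected token_endpoint: $current" >&2
    return 1
  fi
  # Send only the type and the new key; the other auth fields stay unchanged.
  jq -n --rawfile key "$3" '{auth: {type: "oauth2_jwt_bearer", private_key: $key}}' |
    claude_tag_curl "$url" -H 'Content-Type: application/json' --data-binary @-
}
```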

### Beta Claude Tag Bundle Credential AWS SigV4 Auth

- `BetaClaudeTagBundleCredentialAWSSigV4Auth object`

  A credential of the type `aws_sigv4`, which is managed in claude.ai.

  - `type: "aws_sigv4"`

### Beta Claude Tag Bundle Credential Basic Auth

- `BetaClaudeTagBundleCredentialBasicAuth object`

  The credential sends a username and password using HTTP Basic authentication. Neither is returned.

  - `type: "basic"`

### Beta Claude Tag Bundle Credential Basic Auth Param

- `BetaClaudeTagBundleCredentialBasicAuthParam object`

  Send a username and password using HTTP Basic authentication.

  - `type: "basic"`

  - `password: string`

    The password, up to 8,192 bytes. It can be empty. Never returned.

  - `username: string`

    The username, 1 to 512 bytes. Never returned.
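
The limits on this object are in bytes rather than characters, so a client-side check has to encode each string first. This is a minimal sketch: `basic_auth_param` is a hypothetical helper, and the username is a placeholder.

```python
def basic_auth_param(username: str, password: str) -> dict:
    """Build a `basic` auth object (hypothetical helper)."""
    # This helper counts the bytes of the UTF-8 encoding.
    if not 1 <= len(username.encode("utf-8")) <= 512:
        raise ValueError("username must be 1 to 512 bytes")
    # An empty password is allowed, so only the upper bound is checked.
    if len(password.encode("utf-8")) > 8192:
        raise ValueError("password must be at most 8,192 bytes")
    return {"type": "basic", "password": password, "username": username}


# "deploy-bot" is a placeholder username.
auth = basic_auth_param("deploy-bot", "")
```

In UTF-8, a username of 257 `é` characters encodes to 514 bytes and fails the check, even though it is well under 512 characters.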

### Beta Claude Tag Bundle Credential Bearer Auth

- `BetaClaudeTagBundleCredentialBearerAuth object`

  The credential sends fixed headers.

  - `type: "bearer"`

  - `headers: array of BetaClaudeTagBundleCredentialHeader`

    The headers the credential sends. Their values are never returned.

    - `name: string`

      The header's name.
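
Because only header names are returned, a client can confirm which headers a credential sends but not what they contain. A minimal sketch of that check follows; `missing_headers` and the sample names are hypothetical, and the case-insensitive comparison assumes standard HTTP header-name semantics.

```python
def missing_headers(auth: dict, expected: list[str]) -> list[str]:
    """Return expected header names absent from a returned `bearer` object (hypothetical helper)."""
    # Assumption: names compare case-insensitively, as HTTP header names do.
    present = {header["name"].lower() for header in auth["headers"]}
    return [name for name in expected if name.lower() not in present]


# Placeholder response object: it carries names only, never values.
returned = {"type": "bearer", "headers": [{"name": "Authorization"}]}
missing = missing_headers(returned, ["authorization", "X-Example-Team"])
```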

### Beta Claude Tag Bundle Credential Bearer Auth Param

- `BetaClaudeTagBundleCredentialBearerAuthParam object`

  Send fixed headers. Each replaces a header of the same name that the session sent.

  - `type: "bearer"`

  - `headers: array of BetaClaudeTagBundleCredentialHeaderParam`

    The headers to send, from 1 to 16 entries.

    - `name: string`

      An HTTP header name, up to 128 bytes.

    - `value: string`

      The header's full value, including any scheme, as in `Bearer sk_...`. Up to 8,192 bytes. Never returned.
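
The sketch here builds this object and models the replacement rule locally, as one way to reason about what a request would carry. Both functions and the header values are hypothetical.

```python
def bearer_auth_param(headers: dict[str, str]) -> dict:
    """Build a `bearer` auth object (hypothetical helper)."""
    if not 1 <= len(headers) <= 16:
        raise ValueError("send 1 to 16 headers")
    for name, value in headers.items():
        # The limits are in bytes.
        if len(name.encode()) > 128:
            raise ValueError(f"header name too long: {name}")
        if len(value.encode()) > 8192:
            raise ValueError(f"header value too long: {name}")
    return {
        "type": "bearer",
        "headers": [{"name": n, "value": v} for n, v in headers.items()],
    }


def apply_headers(session_headers: dict[str, str], auth: dict) -> dict[str, str]:
    """Model the replacement rule locally (hypothetical helper)."""
    # Each header replaces a session header of the same name.
    replaced = {h["name"] for h in auth["headers"]}
    merged = {n: v for n, v in session_headers.items() if n not in replaced}
    merged.update({h["name"]: h["value"] for h in auth["headers"]})
    return merged


# Placeholder token; the value includes the `Bearer` scheme.
auth = bearer_auth_param({"Authorization": "Bearer example-token"})
sent = apply_headers({"Authorization": "stale", "Accept": "application/json"}, auth)
```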

### Beta Claude Tag Bundle Credential Body Param Auth

- `BetaClaudeTagBundleCredentialBodyParamAuth object`

  A credential of type `body_param`, which is managed in claude.ai.

  - `type: "body_param"`

### Beta Claude Tag Bundle Credential GCP IAP Auth

- `BetaClaudeTagBundleCredentialGCPIAPAuth object`

  A credential of type `gcp_iap`, which is managed in claude.ai.

  - `type: "gcp_iap"`

### Beta Claude Tag Bundle Credential GCP Service Account Key Auth

- `BetaClaudeTagBundleCredentialGCPServiceAccountKeyAuth object`

  The credential sends an access token that Claude Tag obtains with a Google Cloud service-account key.

  - `type: "gcp_service_account_key"`

  - `scope: string`

    The OAuth scope of the credential's access tokens.

  - `subject: string or null`

    The email address of the Google Workspace user the credential acts as. Null when it acts as the service account itself.

### Beta Claude Tag Bundle Credential GCP Service Account Key Auth Param

- `BetaClaudeTagBundleCredentialGCPServiceAccountKeyAuthParam object`

  Send an access token that Claude Tag obtains with a Google Cloud service-account key.

  - `type: "gcp_service_account_key"`

  - `key: string`

    The JSON key file of a Google Cloud service account. Never returned.

  - `scope: string`

    One or more OAuth scopes, separated by spaces.

  - `subject: optional string or null`

    The email address of the Google Workspace user to act as. When null, the credential acts as the service account itself.
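
Both `key` and `scope` are strings, not a nested object and an array. This minimal sketch assumes `key` holds the text of the key file; `gcp_key_auth_param`, the stub key, the two scopes, and the email address are illustrative only.

```python
import json
from typing import Optional


def gcp_key_auth_param(
    key_file_text: str, scopes: list[str], subject: Optional[str] = None
) -> dict:
    """Build a `gcp_service_account_key` auth object (hypothetical helper)."""
    json.loads(key_file_text)  # Raises early if the text is not valid JSON.
    if not scopes:
        raise ValueError("at least one OAuth scope is required")
    return {
        "type": "gcp_service_account_key",
        # Assumption: `key` is the key file's text, sent as one string.
        "key": key_file_text,
        "scope": " ".join(scopes),  # Scopes are separated by spaces.
        "subject": subject,  # None serializes to null: act as the service account.
    }


# Stub key for illustration; a real key file contains many more fields.
auth = gcp_key_auth_param(
    json.dumps({"type": "service_account"}),
    [
        "https://www.googleapis.com/auth/drive.readonly",
        "https://www.googleapis.com/auth/calendar.readonly",
    ],
    subject="user@example.com",
)
```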

### Beta Claude Tag Bundle Credential GCP Service Account Key Auth Update

- `BetaClaudeTagBundleCredentialGCPServiceAccountKeyAuthUpdate object`

  Send an access token that Claude Tag obtains with a Google Cloud service-account key. Omitted fields are left unchanged.

  - `type: "gcp_service_account_key"`

  - `key: optional string`

    The JSON key file of a Google Cloud service account. Required when the update changes another field of `auth` or lets the credential match requests that it did not match before. Never returned.

  - `scope: optional string`

    One or more OAuth scopes, separated by spaces.

  - `subject: optional string or null`

    The email address of the Google Workspace user to act as. When null, the credential acts as the service account itself.
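
Omitting `subject` and sending it as null have different effects, so a client needs a way to tell the two apart. One option is a sentinel value, sketched here. `gcp_key_auth_update`, `UNSET`, and `widens_match` are hypothetical names.

```python
UNSET = object()  # Hypothetical sentinel meaning "leave this field out".


def gcp_key_auth_update(key=UNSET, scope=UNSET, subject=UNSET, widens_match=False) -> dict:
    """Build a `gcp_service_account_key` update (hypothetical helper).

    `widens_match` is a hypothetical flag: True when the same update lets
    the credential match requests it did not match before.
    """
    # This helper asks for `key` whenever another field is sent.
    changes_other_field = scope is not UNSET or subject is not UNSET
    if (changes_other_field or widens_match) and key is UNSET:
        raise ValueError("`key` is required for this update")
    fields = {"key": key, "scope": scope, "subject": subject}
    update = {"type": "gcp_service_account_key"}
    update.update({n: v for n, v in fields.items() if v is not UNSET})
    return update


# Stop acting as a Workspace user: `subject` is null and `scope` is omitted.
update = gcp_key_auth_update(key="{}", subject=None)  # "{}" is a stub key.
```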

### Beta Claude Tag Bundle Credential Header

- `BetaClaudeTagBundleCredentialHeader object`

  A header a credential sends.

  - `name: string`

    The header's name.

### Beta Claude Tag Bundle Credential Header Param

- `BetaClaudeTagBundleCredentialHeaderParam object`

  A header for a credential to send.

  - `name: string`

    An HTTP header name, up to 128 bytes.

  - `value: string`

    The header's full value, including any scheme, as in `Bearer sk_...`. Up to 8,192 bytes. Never returned.

### Beta Claude Tag Bundle Credential MCP OAuth Auth

- `BetaClaudeTagBundleCredentialMCPOAuthAuth object`

  A credential of type `mcp_oauth`, which is managed in claude.ai.

  - `type: "mcp_oauth"`

### Beta Claude Tag Bundle Credential OAuth2 Authorization Code Auth

- `BetaClaudeTagBundleCredentialOAuth2AuthorizationCodeAuth object`

  A credential of type `oauth2_authorization_code`, which is managed in claude.ai.

  - `type: "oauth2_authorization_code"`

### Beta Claude Tag Bundle Credential OAuth2 Client Credentials Auth

- `BetaClaudeTagBundleCredentialOAuth2ClientCredentialsAuth object`

  A credential of type `oauth2_client_credentials`, which is managed in claude.ai.

  - `type: "oauth2_client_credentials"`
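
Seven of the auth objects on this page carry only a `type` and are managed in claude.ai. A script that walks a Bundle's credentials could filter on that field, as in this minimal sketch; the constant and function names are hypothetical.

```python
# The types this page marks as managed in claude.ai.
MANAGED_IN_CLAUDE_AI = frozenset({
    "anthropic_oidc",
    "aws_sigv4",
    "body_param",
    "gcp_iap",
    "mcp_oauth",
    "oauth2_authorization_code",
    "oauth2_client_credentials",
})


def is_managed_in_claude_ai(auth: dict) -> bool:
    """Return True when the auth object's type is in the set (hypothetical helper)."""
    return auth["type"] in MANAGED_IN_CLAUDE_AI


# Placeholder auth objects, reduced to their `type` field.
auths = [{"type": "basic"}, {"type": "mcp_oauth"}, {"type": "gcp_iap"}]
managed = [a["type"] for a in auths if is_managed_in_claude_ai(a)]
```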

### Beta Claude Tag Bundle Credential OAuth2 JWT Bearer Auth

- `BetaClaudeTagBundleCredentialOAuth2JWTBearerAuth object`

  The credential sends an access token that Claude Tag obtains with a signed JWT (RFC 7523).

  - `type: "oauth2_jwt_bearer"`

  - `audience: string`

    The JWT's `aud` claim.

  - `issuer: string`

    The JWT's `iss` claim.

  - `jwt_lifetime_seconds: number`

    The number of seconds each JWT is valid.

    format: int32

  - `scope: string or null`

    The JWT's `scope` claim. Null when the JWT has no such claim.

  - `subject: string or null`

    The JWT's `sub` claim. Null when the JWT has no such claim.

  - `token_endpoint: string`

    The URL of the endpoint that exchanges the JWT for an access token.

### Beta Claude Tag Bundle Credential OAuth2 JWT Bearer Auth Param

- `BetaClaudeTagBundleCredentialOAuth2JWTBearerAuthParam object`

  Send an access token that Claude Tag obtains with a signed JWT (RFC 7523).

  - `type: "oauth2_jwt_bearer"`

  - `audience: string`

    The JWT's `aud` claim.

  - `issuer: string`

    The JWT's `iss` claim.

  - `private_key: string`

    An unencrypted RSA private key in PEM format. Never returned.

  - `token_endpoint: string`

    The HTTPS URL of the endpoint that exchanges the JWT for an access token.

  - `jwt_lifetime_seconds: optional number or null`

    The number of seconds each JWT is valid, from 1 to 3,600. Defaults to 300.

    format: int32

  - `scope: optional string or null`

    The JWT's `scope` claim. Null omits the claim.

  - `subject: optional string or null`

    The JWT's `sub` claim. Null omits the claim.
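
To show how these fields relate to JWT claims, this sketch validates an object and derives the claims it describes. `expected_claims` and all values are hypothetical.

```python
from urllib.parse import urlparse


def expected_claims(auth: dict) -> dict:
    """Map an `oauth2_jwt_bearer` object to JWT claims (hypothetical helper)."""
    if urlparse(auth["token_endpoint"]).scheme != "https":
        raise ValueError("token_endpoint must be an HTTPS URL")
    lifetime = auth.get("jwt_lifetime_seconds")
    if lifetime is not None and not 1 <= lifetime <= 3600:
        raise ValueError("jwt_lifetime_seconds must be 1 to 3,600")
    claims = {"iss": auth["issuer"], "aud": auth["audience"]}
    for field, claim in (("scope", "scope"), ("subject", "sub")):
        if auth.get(field) is not None:  # A missing or null field adds no claim.
            claims[claim] = auth[field]
    return claims


# Placeholder values throughout.
auth = {
    "type": "oauth2_jwt_bearer",
    "audience": "https://auth.example.com",
    "issuer": "example-client",
    "private_key": "<PEM text>",
    "token_endpoint": "https://auth.example.com/token",
    "scope": None,
    "subject": "user@example.com",
}
claims = expected_claims(auth)
```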

### Beta Claude Tag Bundle Credential OAuth2 JWT Bearer Auth Update

- `BetaClaudeTagBundleCredentialOAuth2JWTBearerAuthUpdate object`

  Send an access token that Claude Tag obtains with a signed JWT (RFC 7523). Omitted fields are left unchanged.

  - `type: "oauth2_jwt_bearer"`

  - `audience: optional string`

    The JWT's `aud` claim.

  - `issuer: optional string`

    The JWT's `iss` claim.

  - `jwt_lifetime_seconds: optional number or null`

    The number of seconds each JWT is valid, from 1 to 3,600. Null resets it to 300.

    format: int32

  - `private_key: optional string`

    An unencrypted RSA private key in PEM format. Required when the update changes another field of `auth` or lets the credential match requests that it did not match before. Sending only a new key keeps the current `token_endpoint`, so verify that URL first. Never returned.

  - `scope: optional string or null`

    The JWT's `scope` claim. Null omits the claim.

  - `subject: optional string or null`

    The JWT's `sub` claim. Null omits the claim.

  - `token_endpoint: optional string`

    The HTTPS URL of the endpoint that exchanges the JWT for an access token.
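
The update rules for this object can be modeled on the client before sending a request. This is a sketch, not the server's logic: both functions and all values are hypothetical, and it does not model the case where the update lets the credential match new requests.

```python
def preview_jwt_update(current: dict, update: dict) -> dict:
    """Predict the returned auth object after an update (hypothetical helper)."""
    result = dict(current)  # Omitted fields keep their current values.
    for field, value in update.items():
        if field == "private_key":
            continue  # The key is never returned.
        if field == "jwt_lifetime_seconds" and value is None:
            value = 300  # Null resets the lifetime.
        result[field] = value
    if result != current and "private_key" not in update:
        raise ValueError("`private_key` is required when another field changes")
    return result


def key_rotation_update(current: dict, new_key: str, trusted_endpoint: str) -> dict:
    """Build a key-only update after checking the endpoint (hypothetical helper)."""
    if current["token_endpoint"] != trusted_endpoint:
        raise ValueError("unexpected token_endpoint; review it before rotating")
    return {"type": "oauth2_jwt_bearer", "private_key": new_key}


# Placeholder values throughout.
current = {
    "type": "oauth2_jwt_bearer",
    "audience": "https://auth.example.com",
    "issuer": "example-client",
    "jwt_lifetime_seconds": 900,
    "scope": "read",
    "subject": None,
    "token_endpoint": "https://auth.example.com/token",
}
preview = preview_jwt_update(current, {
    "type": "oauth2_jwt_bearer",
    "private_key": "<PEM text>",
    "jwt_lifetime_seconds": None,
})
rotation = key_rotation_update(current, "<PEM text>", "https://auth.example.com/token")
```

The endpoint check comes first because JWTs signed with the new key are sent to whatever `token_endpoint` is already stored.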

### Beta Claude Tag Deleted Bundle Credential

- `BetaClaudeTagDeletedBundleCredential object`

  Confirms that a credential was deleted.

  - `type: "bundle_credential_deleted"`

  - `bundle_credential_id: string`

    The identifier the credential had.