---
title: Data Controls
url: https://platform.claude.com/docs/en/api/beta/user_profiles/providers/google/data_controls
---

# Data Controls

## Get Google-Managed Data Controls

**GET** `/v1/user_profiles/{user_profile_id}/providers/google/data_controls`

Get the profile's encryption keys and storage buckets for Claude on Google Cloud's Agent Platform, with each region's status.

### Path parameters

- `user_profile_id: string`

  The ID of the user profile whose Google-managed data controls to retrieve (`uprof_...`).

### Headers

- `"anthropic-version": optional string`

  The version of the Claude API you want to use.

  Read more in the [versioning and version history documentation](https://platform.claude.com/docs/en/api/versioning?sdk=http).

- `"anthropic-beta": optional array of AnthropicBeta`

  This endpoint is in beta, so requests must include `google-managed-data-controls-2026-09-01` in this header even though the header is marked optional.

  - `string`

  - `"computer-use-2024-10-22"`

  - `"computer-use-2025-01-24"`

  - `"output-128k-2025-02-19"`

  - `"mcp-client-2025-04-04"`

  - `"mcp-client-2025-11-20"`

  - `"dev-full-thinking-2025-05-14"`

  - `"interleaved-thinking-2025-05-14"`

  - `"code-execution-2025-05-22"`

  - `"context-1m-2025-08-07"`

  - `"context-management-2025-06-27"`

  - `"model-context-window-exceeded-2025-08-26"`

  - `"fast-mode-2026-02-01"`

  - `"output-300k-2026-03-24"`

  - `"user-profiles-2026-03-24"`

  - `"user-profiles-2026-08-18"`

  - `"user-profiles-2026-09-04"`

  - `"advisor-tool-2026-03-01"`

  - `"managed-agents-2026-04-01"`

  - `"dreaming-2026-04-21"`

  - `"thinking-token-count-2026-05-13"`

  - `"server-side-fallback-2026-06-01"`

  - `"server-side-fallback-2026-07-01"`

  - `"fallback-credit-2026-06-01"`

  - `"fallback-credit-2026-07-01"`

  - `"agent-memory-2026-07-22"`

  - `"mid-conversation-tool-changes-2026-07-01"`

  - `"compact-2026-01-12"`

  - `"computer-use-2025-11-24"`

  - `"mcp-tunnels-2026-06-22"`

  - `"structured-outputs-2025-11-13"`

  - `"task-budgets-2026-03-13"`

  - `"thinking-display-updates-2026-08-18"`

  - `"mid-conversation-output-config-2026-07-01"`

  - `"thinking-binding-controls-2026-08-01"`

  - `"mid-conversation-system-clear-at-2026-08-21"`

  - `"compact-2026-09-04"`

  - `"inline-tools-2026-09-15"`

  - `"mcp-client-2026-09-15"`

  - `"ce-plugins-2026-09-01"`

  - `"spend-limit-reads-2026-09-26"`

  - `"telemetry-destinations-2026-08-11"`

  - `"webhooks-2026-10-07"`

  - `"admin-user-sign-out-2026-10-08"`

  - `"message-threads-2026-08-12"`

  - `"analytics-usage-cost-2026-08-24"`

  - `"experimental-claude-tag-2026-10-21"`

  - `"admin-ip-allowlist-2026-10-22"`

  - `"ce-claude-code-managed-settings-2026-10-06"`

  - `"ce-connectors-2026-09-16"`

  - `"ce-project-tags-2026-10-09"`

  - `"efs-2026-10-01"`

  - `"google-managed-data-controls-2026-09-01"`

  - `"mcp-client-2026-11-21"`

  - `"platform-efs-attestation-2026-11-05"`

  - `"resumption-2026-10-08"`

  - `"thinking-display-titles-2026-12-01"`

  - `"user-profiles-billing-2026-10-01"`

- `"anthropic-workspace-id": optional string`

  Optional header to select the Workspace for this request. The value is a Workspace ID (for example, `wrkspc_011CZkZaBF1tNoB5wlCeusgy`).

  Only needed for credentials that can act on more than one Workspace. A credential that belongs to a specific Workspace may omit it; if sent, it must match that Workspace.
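
The header rules above can be sketched as a small shell function: the beta value is always sent, and the Workspace header is added only when you supply an ID. The function name `data_controls_headers` is hypothetical, and the version and beta values are copied from the example request on this page, so check them against the versions you use.

```bash
# Hypothetical helper: prints the request headers, one per line.
# Usage: data_controls_headers [workspace_id]
data_controls_headers() {
  printf '%s\n' 'anthropic-version: 2026-10-21'
  # Beta values are comma-separated; the data controls beta is required.
  printf '%s\n' 'anthropic-beta: user-profiles-2026-09-04,google-managed-data-controls-2026-09-01'
  # Add the Workspace header only when a Workspace ID was passed in.
  if [ -n "${1:-}" ]; then
    printf 'anthropic-workspace-id: %s\n' "$1"
  fi
}

data_controls_headers wrkspc_011CZkZaBF1tNoB5wlCeusgy
```

You can write the output to a file and pass it to curl 7.55.0 or later with `-H @headers.txt` (the file name is arbitrary). The credential header is left out so that the secret is not written to disk.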

### Returns

- `BetaGoogleManagedDataControls object`

  A user profile's encryption key and storage bucket settings for Claude on Google Cloud's Agent Platform. Every user profile has exactly one of these objects. You can read and update it, but not create or delete it.

  Keys and buckets are set per region, and a request's region depends on the Google endpoint it is sent to. `us` covers the US multi-region endpoint and the regional endpoint of every location whose name starts with `us-`. `eu` covers the EU multi-region endpoint and the regional endpoint of every location whose name starts with `europe-`. `sg` covers the `asia-southeast1` regional endpoint. `global` covers the global endpoint, wherever Google serves the request. Anthropic may add regions.

  - `type: "google_managed_data_controls"`

    Object type. Always `google_managed_data_controls`.

  - `bucket_label_value: string`

    The label value that every bucket set up for this profile must have. It never changes.

  - `cmek: BetaGoogleManagedCMEKControl`

    The customer-managed encryption key control: the key in the end customer's Google Cloud KMS that is set for each region.

    - `BetaGoogleManagedCMEKDisabled object`

      The control is off and has no keys.

      - `type: "disabled"`

      - `retired_keys: array of BetaGoogleManagedRetiredKey`

        Keys that a region has retired, earliest `expires_at` first.

        - `expires_at: string`

          When this entry is removed, in RFC 3339 format.

          format: date-time

        - `external_key_id: string`

          The ID of the retired External Key (`ekey_...`).

        - `region: string`

          The code of the region that retired the key.

    - `BetaGoogleManagedCMEKEnabled object`

      The control is on and has a key for at least one region.

      - `type: "enabled"`

      - `external_key_ids: map[string]`

        The ID of the External Key configured for each region (`ekey_...`), keyed by region code. A region with no key is left out.

      - `retired_keys: array of BetaGoogleManagedRetiredKey`

        Keys that a region has retired, earliest `expires_at` first.

        - `expires_at: string`

          When this entry is removed, in RFC 3339 format.

          format: date-time

        - `external_key_id: string`

          The ID of the retired External Key (`ekey_...`).

        - `region: string`

          The code of the region that retired the key.

      - `status: map[BetaGoogleManagedCMEKRegionStatus]`

        Each region's status for the control, keyed by region code. A region that is not offered to your organization may have no entry, and Anthropic may add regions.

        - `BetaGoogleManagedCMEKRegionNotConfigured object`

          No key is set for this region.

          - `type: "not_configured"`

          - `effective_external_key_id: string or null`

            The ID of the External Key that the region applies now (`ekey_...`). While a replacement key is `pending` or `failed`, this is the previous key. `null` when the region applies no key.

        - `BetaGoogleManagedCMEKRegionPending object`

          The region is validating the configured key, or the key has passed validation and the region has not started to apply it.

          - `type: "pending"`

          - `effective_external_key_id: string or null`

            The ID of the External Key that the region applies now (`ekey_...`). While a replacement key is `pending` or `failed`, this is the previous key. `null` when the region applies no key.

          - `error: string or null`

            Why the latest validation attempt failed. `null` when no attempt has failed.

        - `BetaGoogleManagedCMEKRegionActive object`

          The configured key passed validation, and the region applies it.

          - `type: "active"`

          - `effective_external_key_id: string or null`

            The ID of the External Key that the region applies now (`ekey_...`). While a replacement key is `pending` or `failed`, this is the previous key. `null` when the region applies no key.

          - `error: string or null`

            Why Google Cloud KMS refused the region's latest use of the key. `null` when the region has no refusal to report. A `null` does not mean that the key works.

          - `last_checked_at: string or null`

            When the region last received a successful response from Google Cloud KMS for the key, in RFC 3339 format. `null` when there is no successful response to report.

            format: date-time

          - `validated_at: string`

            When the status last became `active`, in RFC 3339 format.

            format: date-time

        - `BetaGoogleManagedCMEKRegionFailed object`

          The region stopped retrying validation before the configured key passed. To restart validation, send an update that sets a key for the region again. It can be the same key.

          - `type: "failed"`

          - `effective_external_key_id: string or null`

            The ID of the External Key that the region applies now (`ekey_...`). While a replacement key is `pending` or `failed`, this is the previous key. `null` when the region applies no key.

          - `error: string`

            Why the region cannot use the configured key.

        - `BetaGoogleManagedCMEKRegionSuspended object`

          Anthropic has withdrawn or paused its approval of customer-managed keys for this profile, so the region does not apply the control.

          - `type: "suspended"`

          - `effective_external_key_id: string or null`

            The ID of the External Key that the region applies now (`ekey_...`). While a replacement key is `pending` or `failed`, this is the previous key. `null` when the region applies no key.

  - `storage: BetaGoogleManagedStorageControl`

    The customer-owned storage control: the end customer's Cloud Storage bucket that is set for each region.

    - `BetaGoogleManagedStorageDisabled object`

      The control is off and has no buckets.

      - `type: "disabled"`

      - `retired_buckets: array of BetaGoogleManagedRetiredBucket`

        Buckets that a region has retired, earliest `expires_at` first.

        - `bucket_name: string`

          The bucket's Cloud Storage name.

        - `expires_at: string`

          When this entry is removed, in RFC 3339 format.

          format: date-time

        - `project_number: string`

          The number of the Google Cloud project that holds the bucket, in decimal.

        - `region: string`

          The code of the region that retired the bucket.

    - `BetaGoogleManagedStorageEnabled object`

      The control is on and has a bucket for at least one region.

      - `type: "enabled"`

      - `buckets: map[BetaGoogleManagedStorageBucket]`

        The bucket configured for each region, keyed by region code. A region with no bucket is left out.

        - `bucket_name: string`

          The bucket's Cloud Storage name.

        - `kms_key_name: string or null`

          The resource name of the Cloud KMS key that the bucket uses to encrypt objects by default. `null` if the region has not yet confirmed the bucket or if the bucket has no default key.

        - `location: string or null`

          The bucket's location, as Cloud Storage reports it. `null` until the region has confirmed the bucket.

        - `project_id: string or null`

          The ID of the project that holds the bucket. `null` until the region has confirmed the bucket.

        - `project_number: string`

          The number of the Google Cloud project that holds the bucket, in decimal.

      - `retired_buckets: array of BetaGoogleManagedRetiredBucket`

        Buckets that a region has retired, earliest `expires_at` first.

        - `bucket_name: string`

          The bucket's Cloud Storage name.

        - `expires_at: string`

          When this entry is removed, in RFC 3339 format.

          format: date-time

        - `project_number: string`

          The number of the Google Cloud project that holds the bucket, in decimal.

        - `region: string`

          The code of the region that retired the bucket.

      - `status: map[BetaGoogleManagedStorageRegionStatus]`

        Each region's status for the control, keyed by region code. A region that is not offered to your organization may have no entry, and Anthropic may add regions.

        - `BetaGoogleManagedStorageRegionNotConfigured object`

          No bucket is set for this region.

          - `type: "not_configured"`

          - `effective_bucket: BetaGoogleManagedBucketReference or null`

            The bucket that the region applies now. While a replacement bucket is `pending` or `failed`, this is the previous bucket. `null` when the region applies no bucket.

            - `bucket_name: string`

              The bucket's Cloud Storage name.

            - `project_number: string`

              The number of the Google Cloud project that holds the bucket, in decimal.

        - `BetaGoogleManagedStorageRegionPending object`

          The region is verifying the configured bucket.

          - `type: "pending"`

          - `effective_bucket: BetaGoogleManagedBucketReference or null`

            The bucket that the region applies now. While a replacement bucket is `pending` or `failed`, this is the previous bucket. `null` when the region applies no bucket.

          - `failed_checks: array of BetaGoogleManagedStorageFailedCheck`

            The checks that the latest reported verification attempt failed. Empty when none has failed.

            - `check: "label_mismatch" or "location_mismatch" or "encryption" or 8 more`

              Which check failed, such as `label_mismatch` or `grant_mismatch`. Anthropic may add values.

              - `"label_mismatch"`

              - `"location_mismatch"`

              - `"encryption"`

              - `"versioning"`

              - `"bucket_settings"`

              - `"lifecycle_rules"`

              - `"deletion_policy"`

              - `"grant_mismatch"`

              - `"kms_key_refused"`

              - `"probe_failed"`

              - `"project_not_verified"`

            - `message: string`

              What failed and, where the end customer can fix it, what to change.

            - `role: "ingest" or "read" or "maintenance" or 2 more or null`

              For a check that concerns one of the accounts Anthropic uses to reach the bucket, the kind of access that account has, such as `ingest`. `null` for any other check. Anthropic may add values.

              - `"ingest"`

              - `"read"`

              - `"maintenance"`

              - `"media_erasure"`

              - `"verify"`

        - `BetaGoogleManagedStorageRegionActive object`

          The configured bucket passed verification, and the region applies it.

          - `type: "active"`

          - `effective_bucket: BetaGoogleManagedBucketReference or null`

            The bucket that the region applies now. While a replacement bucket is `pending` or `failed`, this is the previous bucket. `null` when the region applies no bucket.

          - `failed_checks: array of BetaGoogleManagedStorageFailedCheck`

            The checks that the latest reported daily verification failed. Empty when it passed.

            - `check: "label_mismatch" or "location_mismatch" or "encryption" or 8 more`

              Which check failed, such as `label_mismatch` or `grant_mismatch`. Anthropic may add values.

            - `message: string`

              What failed and, where the end customer can fix it, what to change.

            - `role: "ingest" or "read" or "maintenance" or 2 more or null`

              For a check that concerns one of the accounts Anthropic uses to reach the bucket, the kind of access that account has, such as `ingest`. `null` for any other check. Anthropic may add values.

          - `validated_at: string`

            When the status last became `active`, in RFC 3339 format.

            format: date-time

        - `BetaGoogleManagedStorageRegionFailed object`

          The region stopped retrying verification before the configured bucket passed. To restart verification, send an update that sets a bucket for the region again. It can be the same bucket.

          - `type: "failed"`

          - `effective_bucket: BetaGoogleManagedBucketReference or null`

            The bucket that the region applies now. While a replacement bucket is `pending` or `failed`, this is the previous bucket. `null` when the region applies no bucket.

          - `failed_checks: array of BetaGoogleManagedStorageFailedCheck`

            The checks that the latest reported verification attempt failed.

            - `check: "label_mismatch" or "location_mismatch" or "encryption" or 8 more`

              Which check failed, such as `label_mismatch` or `grant_mismatch`. Anthropic may add values.

            - `message: string`

              What failed and, where the end customer can fix it, what to change.

            - `role: "ingest" or "read" or "maintenance" or 2 more or null`

              For a check that concerns one of the accounts Anthropic uses to reach the bucket, the kind of access that account has, such as `ingest`. `null` for any other check. Anthropic may add values.

        - `BetaGoogleManagedStorageRegionSuspended object`

          Anthropic has withdrawn or paused its approval of customer-owned storage for this profile, so the region does not apply the control.

          - `type: "suspended"`

          - `effective_bucket: BetaGoogleManagedBucketReference or null`

            The bucket that the region applies now. While a replacement bucket is `pending` or `failed`, this is the previous bucket. `null` when the region applies no bucket.

  - `updated_at: string`

    When an update last changed a control or a region's status last changed, in RFC 3339 format. Three events do not change this value: a region entering or leaving the `suspended` status, a change to `last_checked_at` alone, and the removal of a retired entry.

    format: date-time

  - `user_profile_id: string`

    The ID of the user profile that these controls belong to (`uprof_...`).
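
The endpoint-to-region rule in the object description above can be sketched as a pattern match, which is useful for finding the right key in the `status` maps. The function name `region_code_for` and the `unknown` fallback are hypothetical, and passing `us`, `eu`, and `global` to stand for the multi-region and global endpoints is an assumption of this sketch.

```bash
# Hypothetical helper: maps a Google endpoint location to a region code.
# Assumption: "us", "eu", and "global" name the multi-region and global endpoints.
region_code_for() {
  case "$1" in
    us | us-*) echo us ;;
    eu | europe-*) echo eu ;;
    asia-southeast1) echo sg ;;
    global) echo global ;;
    # Anthropic may add regions, so report anything else instead of guessing.
    *) echo unknown ;;
  esac
}

region_code_for us-central1      # prints us
region_code_for europe-west4     # prints eu
region_code_for asia-southeast1  # prints sg
```

`sg` is an exact match rather than a prefix, so other `asia-` locations fall through to `unknown`.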

### Example

```bash
# Requires USER_PROFILE_ID (uprof_...) and ANTHROPIC_API_KEY in the environment.
curl "https://api.anthropic.com/v1/user_profiles/$USER_PROFILE_ID/providers/google/data_controls" \
    -H 'anthropic-version: 2026-10-21' \
    -H 'anthropic-beta: user-profiles-2026-09-04,google-managed-data-controls-2026-09-01' \
    -H "Authorization: Bearer $ANTHROPIC_API_KEY"
```

#### Response (200)

```json
{
  "bucket_label_value": "2f6d8c3a-91b4-4e57-8a0c-d5e1f7b3a924",
  "cmek": {
    "retired_keys": [
      {
        "expires_at": "2026-09-29T09:14:03Z",
        "external_key_id": "ekey_01SDCCSbTxrXDpWc1phhtcfK",
        "region": "us"
      }
    ],
    "type": "disabled"
  },
  "storage": {
    "retired_buckets": [],
    "type": "disabled"
  },
  "type": "google_managed_data_controls",
  "updated_at": "2026-08-30T09:14:03Z",
  "user_profile_id": "uprof_011CZkZCu8hGbp5mYRQgUmz9"
}
```
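
Both controls are `disabled` in this response, so neither has a `status` map. When a control is `enabled`, each region reports one of five status types, and `cmek` and `storage` use the same five. A minimal sketch of acting on them follows; the function name `region_next_step` and the messages it prints are hypothetical.

```bash
# Hypothetical helper: suggests a next step for one region's status.
# $1: the status "type".
# $2: optional problem text (a CMEK "error" or a storage failed check "message").
region_next_step() {
  status_type=$1
  problem=${2:-}
  case "$status_type" in
    not_configured) echo 'nothing set for this region' ;;
    # Validation or verification is still in progress, or a validated key is not applied yet.
    pending) echo 'wait and read the status again' ;;
    active)
      # An active region can still report a KMS refusal or a failed daily check.
      if [ -n "$problem" ]; then
        echo "investigate: $problem"
      else
        echo 'no problem reported'
      fi
      ;;
    # The region has stopped retrying; an update restarts it.
    failed) echo 'fix the cause, then send the key or bucket again' ;;
    suspended) echo 'approval withdrawn or paused; control not applied' ;;
    *) echo "unrecognized status: $status_type" ;;
  esac
}

region_next_step pending  # prints wait and read the status again
```

If `jq` is available, `jq -r '.cmek.status // {} | to_entries[] | "\(.key) \(.value.type)"'` lists each region code with its status type and prints nothing when the control is off. The `active` branch says "no problem reported" rather than "working" because a `null` CMEK `error` does not mean that the key works.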

## Update Google-Managed Data Controls

**POST** `/v1/user_profiles/{user_profile_id}/providers/google/data_controls`

Turn a control on or off, or change the key or bucket set for a region. Controls and regions that you leave out stay as they are.
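
Because a control you leave out stays as it is, the request body needs only the control you want to change. A minimal sketch follows. The function names `update_body` and `send_update` are hypothetical, and the headers match the POST example on this page.

```bash
# Hypothetical helper: builds a body from optional cmek ($1) and storage ($2) JSON objects.
update_body() {
  cmek=${1:-}
  storage=${2:-}
  if [ -n "$cmek" ] && [ -n "$storage" ]; then
    printf '{"cmek":%s,"storage":%s}\n' "$cmek" "$storage"
  elif [ -n "$cmek" ]; then
    printf '{"cmek":%s}\n' "$cmek"
  elif [ -n "$storage" ]; then
    printf '{"storage":%s}\n' "$storage"
  else
    echo 'send cmek, storage, or both' >&2
    return 1
  fi
}

# Hypothetical helper: sends the body in $1. curl uses POST when -d is given.
send_update() {
  curl "https://api.anthropic.com/v1/user_profiles/$USER_PROFILE_ID/providers/google/data_controls" \
    -H 'Content-Type: application/json' \
    -H 'anthropic-version: 2026-10-21' \
    -H 'anthropic-beta: user-profiles-2026-09-04,google-managed-data-controls-2026-09-01' \
    -H "Authorization: Bearer $ANTHROPIC_API_KEY" \
    -d "$1"
}

# Body that turns storage off and leaves cmek unchanged.
update_body '' '{"type":"disabled"}'  # prints {"storage":{"type":"disabled"}}
```

To send it, set `USER_PROFILE_ID` and `ANTHROPIC_API_KEY` and pass the printed body to `send_update`. Turning storage off removes every region's bucket.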

### Path parameters

- `user_profile_id: string`

  The ID of the user profile whose Google-managed data controls to update (`uprof_...`).

### Headers

- `"anthropic-version": optional string`

  The version of the Claude API you want to use.

  Read more in the [versioning and version history documentation](https://platform.claude.com/docs/en/api/versioning?sdk=http).

- `"anthropic-beta": optional array of AnthropicBeta`

  This endpoint is in beta, so requests must include `google-managed-data-controls-2026-09-01` in this header even though the header is marked optional.

  - `string`

  - `"computer-use-2024-10-22"`

  - `"computer-use-2025-01-24"`

  - `"output-128k-2025-02-19"`

  - `"mcp-client-2025-04-04"`

  - `"mcp-client-2025-11-20"`

  - `"dev-full-thinking-2025-05-14"`

  - `"interleaved-thinking-2025-05-14"`

  - `"code-execution-2025-05-22"`

  - `"context-1m-2025-08-07"`

  - `"context-management-2025-06-27"`

  - `"model-context-window-exceeded-2025-08-26"`

  - `"fast-mode-2026-02-01"`

  - `"output-300k-2026-03-24"`

  - `"user-profiles-2026-03-24"`

  - `"user-profiles-2026-08-18"`

  - `"user-profiles-2026-09-04"`

  - `"advisor-tool-2026-03-01"`

  - `"managed-agents-2026-04-01"`

  - `"dreaming-2026-04-21"`

  - `"thinking-token-count-2026-05-13"`

  - `"server-side-fallback-2026-06-01"`

  - `"server-side-fallback-2026-07-01"`

  - `"fallback-credit-2026-06-01"`

  - `"fallback-credit-2026-07-01"`

  - `"agent-memory-2026-07-22"`

  - `"mid-conversation-tool-changes-2026-07-01"`

  - `"compact-2026-01-12"`

  - `"computer-use-2025-11-24"`

  - `"mcp-tunnels-2026-06-22"`

  - `"structured-outputs-2025-11-13"`

  - `"task-budgets-2026-03-13"`

  - `"thinking-display-updates-2026-08-18"`

  - `"mid-conversation-output-config-2026-07-01"`

  - `"thinking-binding-controls-2026-08-01"`

  - `"mid-conversation-system-clear-at-2026-08-21"`

  - `"compact-2026-09-04"`

  - `"inline-tools-2026-09-15"`

  - `"mcp-client-2026-09-15"`

  - `"ce-plugins-2026-09-01"`

  - `"spend-limit-reads-2026-09-26"`

  - `"telemetry-destinations-2026-08-11"`

  - `"webhooks-2026-10-07"`

  - `"admin-user-sign-out-2026-10-08"`

  - `"message-threads-2026-08-12"`

  - `"analytics-usage-cost-2026-08-24"`

  - `"experimental-claude-tag-2026-10-21"`

  - `"admin-ip-allowlist-2026-10-22"`

  - `"ce-claude-code-managed-settings-2026-10-06"`

  - `"ce-connectors-2026-09-16"`

  - `"ce-project-tags-2026-10-09"`

  - `"efs-2026-10-01"`

  - `"google-managed-data-controls-2026-09-01"`

  - `"mcp-client-2026-11-21"`

  - `"platform-efs-attestation-2026-11-05"`

  - `"resumption-2026-10-08"`

  - `"thinking-display-titles-2026-12-01"`

  - `"user-profiles-billing-2026-10-01"`

- `"anthropic-workspace-id": optional string`

  Optional header to select the Workspace for this request. The value is a Workspace ID (for example, `wrkspc_011CZkZaBF1tNoB5wlCeusgy`).

  Only needed for credentials that can act on more than one Workspace. A credential that belongs to a specific Workspace may omit it; if sent, it must match that Workspace.

### Body parameters

- `cmek: optional BetaGoogleManagedCMEKControlParams`

  The customer-managed encryption key control. Leave it out to keep the control as it is. Send `cmek`, `storage`, or both.

  - `BetaGoogleManagedCMEKDisabledParams object`

    Turns the control off and removes every region's key.

    - `type: "disabled"`

  - `BetaGoogleManagedCMEKEnabledParams object`

    Turns the control on, or changes its keys while it is on.

    - `type: "enabled"`

    - `external_key_ids: optional map[string] or null`

      The External Key to use in each region, keyed by region code, such as `us` or `eu`. An External Key ID (`ekey_...`) sets that region's key, `null` removes it, and a region you leave out keeps its key. While the control is on, at least one region must have a key.

- `storage: optional BetaGoogleManagedStorageControlParams`

  The customer-owned storage control. Leave it out to keep the control as it is. Send `cmek`, `storage`, or both.

  - `BetaGoogleManagedStorageDisabledParams object`

    Turns the control off and removes every region's bucket.

    - `type: "disabled"`

  - `BetaGoogleManagedStorageEnabledParams object`

    Turns the control on, or changes its buckets while it is on.

    - `type: "enabled"`

    - `buckets: optional map[BetaGoogleManagedBucketReference]`

      The bucket to use in each region, keyed by region code, such as `us` or `eu`. An object with `project_number` and `bucket_name` sets that region's bucket, `null` removes it, and a region you leave out keeps its bucket. A bucket can serve only one region. While the control is on, at least one region must have a bucket.

      - `bucket_name: string`

        The bucket's Cloud Storage name.

      - `project_number: string`

        The number of the Google Cloud project that holds the bucket, in decimal.
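
The per-region rules above (a value sets, `null` removes, an omitted region keeps its setting, and at least one region must remain set) can be modeled locally to preview the effect of an update. This is a sketch of the documented behavior, not the service's implementation. The function name `apply_key_update`, the `region=key` string format, and the `ekey_a` to `ekey_d` IDs are hypothetical.

```bash
# Hypothetical model of the merge rules for external_key_ids.
# $1: current keys as space-separated region=key pairs.
# Remaining arguments: changes as region=key (set) or region=null (remove).
apply_key_update() {
  current=$1
  shift
  for change in "$@"; do
    region=${change%%=*}
    value=${change#*=}
    next=''
    # Unquoted on purpose: split the pairs on spaces, keeping every other region.
    for entry in $current; do
      [ "${entry%%=*}" = "$region" ] || next="$next $entry"
    done
    # Add the changed region back unless the change removes it.
    [ "$value" = null ] || next="$next $region=$value"
    current=${next# }
  done
  if [ -z "$current" ]; then
    echo 'at least one region must have a key while the control is on' >&2
    return 1
  fi
  printf '%s\n' "$current"
}

# Hypothetical key IDs: replace us, remove eu, leave sg out.
apply_key_update 'us=ekey_a eu=ekey_b sg=ekey_c' us=ekey_d eu=null
# prints sg=ekey_c us=ekey_d
```

The matching request body would be `{"cmek":{"type":"enabled","external_key_ids":{"us":"ekey_d","eu":null}}}`. To remove every region's key, send `{"cmek":{"type":"disabled"}}` instead. `buckets` follows the same rules, with the added constraint that a bucket can serve only one region.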

### Returns

- `BetaGoogleManagedDataControls object`

  A user profile's encryption key and storage bucket settings for Claude on Google Cloud's Agent Platform. Every user profile has exactly one of these objects. You can read and update it, but not create or delete it.

  Keys and buckets are set per region, and a request's region depends on the Google endpoint it is sent to. `us` covers the US multi-region endpoint and the regional endpoint of every location whose name starts with `us-`. `eu` covers the EU multi-region endpoint and the regional endpoint of every location whose name starts with `europe-`. `sg` covers the `asia-southeast1` regional endpoint. `global` covers the global endpoint, wherever Google serves the request. Anthropic may add regions.

  - `type: "google_managed_data_controls"`

    Object type. Always `google_managed_data_controls`.

  - `bucket_label_value: string`

    The label value that every bucket set up for this profile must have. It never changes.

  - `cmek: BetaGoogleManagedCMEKControl`

    The customer-managed encryption key control: the key in the end customer's Google Cloud KMS that is set for each region.

    - `BetaGoogleManagedCMEKDisabled object`

      The control is off and has no keys.

      - `type: "disabled"`

      - `retired_keys: array of BetaGoogleManagedRetiredKey`

        Keys that a region has retired, earliest `expires_at` first.

        - `expires_at: string`

          When this entry is removed, in RFC 3339 format.

          format: date-time

        - `external_key_id: string`

          The ID of the retired External Key (`ekey_...`).

        - `region: string`

          The code of the region that retired the key.

    - `BetaGoogleManagedCMEKEnabled object`

      The control is on and has a key for at least one region.

      - `type: "enabled"`

      - `external_key_ids: map[string]`

        The ID of the External Key configured for each region (`ekey_...`), keyed by region code. A region with no key is left out.

      - `retired_keys: array of BetaGoogleManagedRetiredKey`

        Keys that a region has retired, earliest `expires_at` first.

        - `expires_at: string`

          When this entry is removed, in RFC 3339 format.

          format: date-time

        - `external_key_id: string`

          The ID of the retired External Key (`ekey_...`).

        - `region: string`

          The code of the region that retired the key.

      - `status: map[BetaGoogleManagedCMEKRegionStatus]`

        Each region's status for the control, keyed by region code. A region that is not offered to your organization may have no entry, and Anthropic may add regions.

        - `BetaGoogleManagedCMEKRegionNotConfigured object`

          No key is set for this region.

          - `type: "not_configured"`

          - `effective_external_key_id: string or null`

            The ID of the External Key that the region applies now (`ekey_...`). While a replacement key is `pending` or `failed`, this is the previous key. `null` when the region applies no key.

        - `BetaGoogleManagedCMEKRegionPending object`

          The region is validating the configured key, or the key has passed validation and the region has not started to apply it.

          - `type: "pending"`

          - `effective_external_key_id: string or null`

            The ID of the External Key that the region applies now (`ekey_...`). While a replacement key is `pending` or `failed`, this is the previous key. `null` when the region applies no key.

          - `error: string or null`

            Why the latest validation attempt failed. `null` when no attempt has failed.

        - `BetaGoogleManagedCMEKRegionActive object`

          The configured key passed validation, and the region applies it.

          - `type: "active"`

          - `effective_external_key_id: string or null`

            The ID of the External Key that the region applies now (`ekey_...`). While a replacement key is `pending` or `failed`, this is the previous key. `null` when the region applies no key.

          - `error: string or null`

            Why Google Cloud KMS refused the region's latest use of the key. `null` when the region has no refusal to report. A `null` does not mean that the key works.

          - `last_checked_at: string or null`

            When the region last received a successful response from Google Cloud KMS for the key, in RFC 3339 format. `null` when there is no successful response to report.

            format: date-time

          - `validated_at: string`

            When the status last became `active`, in RFC 3339 format.

            format: date-time

        - `BetaGoogleManagedCMEKRegionFailed object`

          The region stopped retrying validation before the configured key passed. To restart validation, send an update that sets a key for the region again. It can be the same key.

          - `type: "failed"`

          - `effective_external_key_id: string or null`

            The ID of the External Key that the region applies now (`ekey_...`). While a replacement key is `pending` or `failed`, this is the previous key. `null` when the region applies no key.

          - `error: string`

            Why the region cannot use the configured key.

        - `BetaGoogleManagedCMEKRegionSuspended object`

          Anthropic has withdrawn or paused its approval of customer-managed keys for this profile, so the region does not apply the control.

          - `type: "suspended"`

          - `effective_external_key_id: string or null`

            The ID of the External Key that the region applies now (`ekey_...`). While a replacement key is `pending` or `failed`, this is the previous key. `null` when the region applies no key.

  - `storage: BetaGoogleManagedStorageControl`

    The customer-owned storage control: the end customer's Cloud Storage bucket that is set for each region.

    - `BetaGoogleManagedStorageDisabled object`

      The control is off and has no buckets.

      - `type: "disabled"`

      - `retired_buckets: array of BetaGoogleManagedRetiredBucket`

        Buckets that a region has retired, earliest `expires_at` first.

        - `bucket_name: string`

          The bucket's Cloud Storage name.

        - `expires_at: string`

          When this entry is removed, in RFC 3339 format.

          format: date-time

        - `project_number: string`

          The number of the Google Cloud project that holds the bucket, in decimal.

        - `region: string`

          The code of the region that retired the bucket.

    - `BetaGoogleManagedStorageEnabled object`

      The control is on and has a bucket for at least one region.

      - `type: "enabled"`

      - `buckets: map[BetaGoogleManagedStorageBucket]`

        The bucket configured for each region, keyed by region code. A region with no bucket is left out.

        - `bucket_name: string`

          The bucket's Cloud Storage name.

        - `kms_key_name: string or null`

          The resource name of the Cloud KMS key that the bucket uses to encrypt objects by default. `null` if the region has not yet confirmed the bucket or if the bucket has no default key.

        - `location: string or null`

          The bucket's location, as Cloud Storage reports it. `null` until the region has confirmed the bucket.

        - `project_id: string or null`

          The ID of the project that holds the bucket. `null` until the region has confirmed the bucket.

        - `project_number: string`

          The number of the Google Cloud project that holds the bucket, in decimal.

      - `retired_buckets: array of BetaGoogleManagedRetiredBucket`

        Buckets that a region has retired, earliest `expires_at` first.

        - `bucket_name: string`

          The bucket's Cloud Storage name.

        - `expires_at: string`

          When this entry is removed, in RFC 3339 format.

          format: date-time

        - `project_number: string`

          The number of the Google Cloud project that holds the bucket, in decimal.

        - `region: string`

          The code of the region that retired the bucket.

      - `status: map[BetaGoogleManagedStorageRegionStatus]`

        Each region's status for the control, keyed by region code. A region that is not offered to your organization may have no entry, and Anthropic may add regions.

        - `BetaGoogleManagedStorageRegionNotConfigured object`

          No bucket is set for this region.

          - `type: "not_configured"`

          - `effective_bucket: BetaGoogleManagedBucketReference or null`

            The bucket that the region applies now. While a replacement bucket is `pending` or `failed`, this is the previous bucket. `null` when the region applies no bucket.

            - `bucket_name: string`

              The bucket's Cloud Storage name.

            - `project_number: string`

              The number of the Google Cloud project that holds the bucket, in decimal.

        - `BetaGoogleManagedStorageRegionPending object`

          The region is verifying the configured bucket.

          - `type: "pending"`

          - `effective_bucket: BetaGoogleManagedBucketReference or null`

            The bucket that the region applies now. While a replacement bucket is `pending` or `failed`, this is the previous bucket. `null` when the region applies no bucket.

          - `failed_checks: array of BetaGoogleManagedStorageFailedCheck`

            The checks that failed in the latest reported verification attempt. Empty when none has failed.

            - `check: "label_mismatch" or "location_mismatch" or "encryption" or 8 more`

              Which check failed, such as `label_mismatch` or `grant_mismatch`. Anthropic may add values.

              - `"label_mismatch"`

              - `"location_mismatch"`

              - `"encryption"`

              - `"versioning"`

              - `"bucket_settings"`

              - `"lifecycle_rules"`

              - `"deletion_policy"`

              - `"grant_mismatch"`

              - `"kms_key_refused"`

              - `"probe_failed"`

              - `"project_not_verified"`

            - `message: string`

              What failed and, where the end customer can fix it, what to change.

            - `role: "ingest" or "read" or "maintenance" or 2 more or null`

              When the check concerns one of the accounts that Anthropic uses to reach the bucket, the kind of access that account has, such as `ingest`. `null` for any other check. Anthropic may add values.

              - `"ingest"`

              - `"read"`

              - `"maintenance"`

              - `"media_erasure"`

              - `"verify"`

        - `BetaGoogleManagedStorageRegionActive object`

          The configured bucket passed verification, and the region applies it.

          - `type: "active"`

          - `effective_bucket: BetaGoogleManagedBucketReference or null`

            The bucket that the region applies now. While a replacement bucket is `pending` or `failed`, this is the previous bucket. `null` when the region applies no bucket.

          - `failed_checks: array of BetaGoogleManagedStorageFailedCheck`

            The checks that failed in the latest reported daily verification. Empty when it passed.

            - `check: "label_mismatch" or "location_mismatch" or "encryption" or 8 more`

              Which check failed, such as `label_mismatch` or `grant_mismatch`. Anthropic may add values.

            - `message: string`

              What failed and, where the end customer can fix it, what to change.

            - `role: "ingest" or "read" or "maintenance" or 2 more or null`

              When the check concerns one of the accounts that Anthropic uses to reach the bucket, the kind of access that account has, such as `ingest`. `null` for any other check. Anthropic may add values.

          - `validated_at: string`

            When the status last became `active`, in RFC 3339 format.

            format: date-time

        - `BetaGoogleManagedStorageRegionFailed object`

          The region stopped retrying verification before the configured bucket passed. To restart verification, send the region a bucket again. It can be the same bucket.

          - `type: "failed"`

          - `effective_bucket: BetaGoogleManagedBucketReference or null`

            The bucket that the region applies now. While a replacement bucket is `pending` or `failed`, this is the previous bucket. `null` when the region applies no bucket.

          - `failed_checks: array of BetaGoogleManagedStorageFailedCheck`

            The checks that failed in the last reported verification attempt.

            - `check: "label_mismatch" or "location_mismatch" or "encryption" or 8 more`

              Which check failed, such as `label_mismatch` or `grant_mismatch`. Anthropic may add values.

            - `message: string`

              What failed and, where the end customer can fix it, what to change.

            - `role: "ingest" or "read" or "maintenance" or 2 more or null`

              When the check concerns one of the accounts that Anthropic uses to reach the bucket, the kind of access that account has, such as `ingest`. `null` for any other check. Anthropic may add values.

        - `BetaGoogleManagedStorageRegionSuspended object`

          Anthropic has withdrawn or paused its approval of customer-owned storage for this profile, so the region does not apply the control.

          - `type: "suspended"`

          - `effective_bucket: BetaGoogleManagedBucketReference or null`

            The bucket that the region applies now. While a replacement bucket is `pending` or `failed`, this is the previous bucket. `null` when the region applies no bucket.

  - `updated_at: string`

    The last time an update changed a control or a region's status changed, in RFC 3339 format. These events do not change this value: a region entering or leaving `suspended`, a change to `last_checked_at` alone, and the removal of a retired entry.

    format: date-time

  - `user_profile_id: string`

    The ID of the user profile that these controls belong to (`uprof_...`).
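
A client might turn each region's storage status into a next step. This is a minimal sketch: `storage_next_step` and its messages are hypothetical, and it assumes you have already read the status `type` and the length of `failed_checks` from the response.

```bash
# Hypothetical helper, not part of the API.
# Arguments: the status type, then the number of entries in failed_checks.
storage_next_step() {
  case "$1" in
    not_configured) echo "set a bucket for this region" ;;
    pending)        echo "wait for verification" ;;
    active)
      # An active region can still report failures from its daily verification.
      if [ "${2:-0}" -gt 0 ]; then echo "fix failed checks"; else echo "ok"; fi
      ;;
    failed)         echo "fix failed checks, then send the bucket again" ;;
    suspended)      echo "control not applied: approval withdrawn or paused" ;;
    # Fall back safely on any value this sketch does not recognize.
    *)              echo "unknown status: $1" ;;
  esac
}

storage_next_step active 2   # prints "fix failed checks"
```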

### Example

```bash
curl "https://api.anthropic.com/v1/user_profiles/$USER_PROFILE_ID/providers/google/data_controls" \
    -H 'Content-Type: application/json' \
    -H 'anthropic-version: 2026-10-21' \
    -H 'anthropic-beta: user-profiles-2026-09-04,google-managed-data-controls-2026-09-01' \
    -H "Authorization: Bearer $ANTHROPIC_API_KEY" \
    -d '{
          "cmek": {
            "type": "enabled",
            "external_key_ids": {
              "us": "ekey_01SDCCSbTxrXDpWc1phhtcfK"
            }
          }
        }'
```

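#### Response (200)

This sample shows the response shape with both controls `disabled` and one retired `us` key. A request that turns `cmek` on, like the example request, returns the `enabled` form of `cmek` instead.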

```json
{
  "bucket_label_value": "2f6d8c3a-91b4-4e57-8a0c-d5e1f7b3a924",
  "cmek": {
    "retired_keys": [
      {
        "expires_at": "2026-09-29T09:14:03Z",
        "external_key_id": "ekey_01SDCCSbTxrXDpWc1phhtcfK",
        "region": "us"
      }
    ],
    "type": "disabled"
  },
  "storage": {
    "retired_buckets": [],
    "type": "disabled"
  },
  "type": "google_managed_data_controls",
  "updated_at": "2026-08-30T09:14:03Z",
  "user_profile_id": "uprof_011CZkZCu8hGbp5mYRQgUmz9"
}
```
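
To see where each region stands after an update, you can read the object back and flatten it to one line per control or region. This sketch reuses the headers from the example request, assumes `jq` is installed, and uses hypothetical helper names.

```bash
# Hypothetical helper: fetch the data controls for the profile ID in $1.
get_data_controls() {
  curl --silent --show-error --fail \
      "https://api.anthropic.com/v1/user_profiles/$1/providers/google/data_controls" \
      -H 'anthropic-version: 2026-10-21' \
      -H 'anthropic-beta: user-profiles-2026-09-04,google-managed-data-controls-2026-09-01' \
      -H "Authorization: Bearer $ANTHROPIC_API_KEY"
}

# Hypothetical helper: read the response on stdin (assumes jq is installed).
# A disabled control has no status map, so it gets a single line.
summarize_controls() {
  jq -r '
    ("cmek", "storage") as $c
    | .[$c] as $ctl
    | if $ctl.type == "disabled" then "\($c): disabled"
      else $ctl.status | to_entries[] | "\($c) \(.key): \(.value.type)"
      end'
}

# Usage: get_data_controls "$USER_PROFILE_ID" | summarize_controls
```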

## Domain types

### Beta Google Managed Bucket Reference

- `BetaGoogleManagedBucketReference object`

  A Cloud Storage bucket, named by the project that holds it and by its own name.

  - `bucket_name: string`

    The bucket's Cloud Storage name.

  - `project_number: string`

    The number of the Google Cloud project that holds the bucket, in decimal.
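
`project_number` is a string of decimal digits, not the project ID. The sketch below formats this shape and rejects a project ID passed by mistake. The helper name, project number, and bucket name are hypothetical.

```bash
# Hypothetical helper. Arguments: project number, then bucket name.
bucket_reference() {
  case "$1" in
    # Reject an empty value or any value that contains a non-digit.
    ''|*[!0-9]*) echo "project_number must be decimal digits" >&2; return 1 ;;
  esac
  # The number stays quoted because the field is a string.
  # Assumption: the bucket name needs no JSON escaping.
  printf '{"bucket_name": "%s", "project_number": "%s"}\n' "$2" "$1"
}

# Placeholder values for illustration.
bucket_reference 123456789012 example-bucket
```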

### Beta Google Managed CMEK Control

- `BetaGoogleManagedCMEKControl = BetaGoogleManagedCMEKDisabled or BetaGoogleManagedCMEKEnabled`

  The customer-managed encryption key control, discriminated by `type`.

  - `BetaGoogleManagedCMEKDisabled object`

    The control is off and has no keys.

    - `type: "disabled"`

    - `retired_keys: array of BetaGoogleManagedRetiredKey`

      Keys that a region has retired, earliest `expires_at` first.

      - `expires_at: string`

        When this entry is removed, in RFC 3339 format.

        format: date-time

      - `external_key_id: string`

        The ID of the retired External Key (`ekey_...`).

      - `region: string`

        The code of the region that retired the key.

  - `BetaGoogleManagedCMEKEnabled object`

    The control is on and has a key for at least one region.

    - `type: "enabled"`

    - `external_key_ids: map[string]`

      The ID of the External Key configured for each region (`ekey_...`), keyed by region code. A region with no key is left out.

    - `retired_keys: array of BetaGoogleManagedRetiredKey`

      Keys that a region has retired, earliest `expires_at` first.

      - `expires_at: string`

        When this entry is removed, in RFC 3339 format.

        format: date-time

      - `external_key_id: string`

        The ID of the retired External Key (`ekey_...`).

      - `region: string`

        The code of the region that retired the key.

    - `status: map[BetaGoogleManagedCMEKRegionStatus]`

      Each region's status for the control, keyed by region code. A region that is not offered to your organization may have no entry. Anthropic may add regions.

      - `BetaGoogleManagedCMEKRegionNotConfigured object`

        No key is set for this region.

        - `type: "not_configured"`

        - `effective_external_key_id: string or null`

          The ID of the External Key that the region applies now (`ekey_...`). While a replacement key is `pending` or `failed`, this is the previous key. `null` when the region applies no key.

      - `BetaGoogleManagedCMEKRegionPending object`

        The region is validating the configured key, or the key has passed validation and the region has not started to apply it.

        - `type: "pending"`

        - `effective_external_key_id: string or null`

          The ID of the External Key that the region applies now (`ekey_...`). While a replacement key is `pending` or `failed`, this is the previous key. `null` when the region applies no key.

        - `error: string or null`

          Why the latest validation attempt failed. `null` when no attempt has failed.

      - `BetaGoogleManagedCMEKRegionActive object`

        The configured key passed validation, and the region applies it.

        - `type: "active"`

        - `effective_external_key_id: string or null`

          The ID of the External Key that the region applies now (`ekey_...`). While a replacement key is `pending` or `failed`, this is the previous key. `null` when the region applies no key.

        - `error: string or null`

          Why Google Cloud KMS refused the region's latest use of the key. `null` when the region has no refusal to report. A `null` does not mean that the key works.

        - `last_checked_at: string or null`

          When the region last got a successful answer from Google Cloud KMS for the key, in RFC 3339 format. `null` when it has none to report.

          format: date-time

        - `validated_at: string`

          When the status last became `active`, in RFC 3339 format.

          format: date-time

      - `BetaGoogleManagedCMEKRegionFailed object`

        The region stopped retrying validation before the configured key passed. To restart validation, send the region a key again. It can be the same key.

        - `type: "failed"`

        - `effective_external_key_id: string or null`

          The ID of the External Key that the region applies now (`ekey_...`). While a replacement key is `pending` or `failed`, this is the previous key. `null` when the region applies no key.

        - `error: string`

          Why the region cannot use the configured key.

      - `BetaGoogleManagedCMEKRegionSuspended object`

        Anthropic has withdrawn or paused its approval of customer-managed keys for this profile, so the region does not apply the control.

        - `type: "suspended"`

        - `effective_external_key_id: string or null`

          The ID of the External Key that the region applies now (`ekey_...`). While a replacement key is `pending` or `failed`, this is the previous key. `null` when the region applies no key.

### Beta Google Managed CMEK Control Params

- `BetaGoogleManagedCMEKControlParams = BetaGoogleManagedCMEKDisabledParams or BetaGoogleManagedCMEKEnabledParams`

  How to set the `cmek` control, discriminated by `type`.

  - `BetaGoogleManagedCMEKDisabledParams object`

    Turns the control off and removes every region's key.

    - `type: "disabled"`

  - `BetaGoogleManagedCMEKEnabledParams object`

    Turns the control on, or changes its keys while it is on.

    - `type: "enabled"`

    - `external_key_ids: optional map[string] or null`

      The External Key to use in each region, keyed by region code, such as `us` or `eu`. An External Key ID (`ekey_...`) sets that region's key, `null` removes it, and a region you leave out keeps its key. While the control is on, at least one region must have a key.
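
The three cases for `external_key_ids` (set, remove, keep) can be sketched as a small body builder. The `cmek_enabled_body` helper and its `region=key` argument format are assumptions of this sketch, and it assumes region codes and key IDs need no JSON escaping.

```bash
# Hypothetical helper: build an update body for the cmek control.
# "us=ekey_..." sets a key, "eu=" sends null to remove it,
# and a region that is not passed is left out, so it keeps its key.
cmek_enabled_body() {
  entries=""
  for pair in "$@"; do
    region=${pair%%=*}
    key=${pair#*=}
    if [ -n "$key" ]; then value="\"$key\""; else value=null; fi
    # Add a comma separator only when an earlier entry exists.
    entries="${entries:+$entries, }\"$region\": $value"
  done
  printf '{"cmek": {"type": "enabled", "external_key_ids": {%s}}}\n' "$entries"
}

# Set the us key, remove the eu key, and leave every other region unchanged.
cmek_enabled_body us=ekey_01SDCCSbTxrXDpWc1phhtcfK eu=
```

The helper does not check that at least one region still has a key after the update, because that depends on the keys already configured.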

### Beta Google Managed CMEK Disabled

- `BetaGoogleManagedCMEKDisabled object`

  The control is off and has no keys.

  - `type: "disabled"`

  - `retired_keys: array of BetaGoogleManagedRetiredKey`

    Keys that a region has retired, earliest `expires_at` first.

    - `expires_at: string`

      When this entry is removed, in RFC 3339 format.

      format: date-time

    - `external_key_id: string`

      The ID of the retired External Key (`ekey_...`).

    - `region: string`

      The code of the region that retired the key.
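
Because `retired_keys` is ordered by earliest `expires_at` first, a scan for entries that are removed before a cutoff can stop at the first entry past it. This sketch uses hypothetical helpers, reads one `expires_at region external_key_id` line per entry, and assumes every timestamp is in UTC (`Z`).

```bash
# Hypothetical helper: turn 2026-09-29T09:14:03Z into 20260929091403.
# Assumption: UTC timestamps. Fractional seconds are dropped.
to_number() {
  printf '%s' "$1" | cut -c1-19 | tr -cd '0-9'
}

# Hypothetical helper: print entries on stdin that expire before the cutoff in $1.
expiring_before() {
  cutoff=$(to_number "$1")
  while read -r expires_at region key_id; do
    # The input is sorted, so every later entry is also at or past the cutoff.
    [ "$(to_number "$expires_at")" -lt "$cutoff" ] || break
    echo "$region $key_id"
  done
}

# The second line is a placeholder entry.
printf '%s\n' \
  '2026-09-29T09:14:03Z us ekey_01SDCCSbTxrXDpWc1phhtcfK' \
  '2026-12-01T00:00:00Z eu ekey_example' |
  expiring_before 2026-10-01T00:00:00Z
```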

### Beta Google Managed CMEK Disabled Params

- `BetaGoogleManagedCMEKDisabledParams object`

  Turns the control off and removes every region's key.

  - `type: "disabled"`
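
A request that turns the control off might look like this sketch. It assumes the same URL and headers as the update example on this page, and `disable_cmek` is a hypothetical name.

```bash
# Hypothetical helper: turn off cmek for the profile ID in $1.
# This removes the key from every region, not just one.
disable_cmek() {
  curl --silent --show-error --fail \
      "https://api.anthropic.com/v1/user_profiles/$1/providers/google/data_controls" \
      -H 'Content-Type: application/json' \
      -H 'anthropic-version: 2026-10-21' \
      -H 'anthropic-beta: user-profiles-2026-09-04,google-managed-data-controls-2026-09-01' \
      -H "Authorization: Bearer $ANTHROPIC_API_KEY" \
      -d '{"cmek": {"type": "disabled"}}'
}

# Usage: disable_cmek "$USER_PROFILE_ID"
```

To remove a single region's key while another region keeps one, send `type: "enabled"` with `null` for that region instead.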

### Beta Google Managed CMEK Enabled

- `BetaGoogleManagedCMEKEnabled object`

  The control is on and has a key for at least one region.

  - `type: "enabled"`

  - `external_key_ids: map[string]`

    The ID of the External Key configured for each region (`ekey_...`), keyed by region code. A region with no key is left out.

  - `retired_keys: array of BetaGoogleManagedRetiredKey`

    Keys that a region has retired, earliest `expires_at` first.

    - `expires_at: string`

      When this entry is removed, in RFC 3339 format.

      format: date-time

    - `external_key_id: string`

      The ID of the retired External Key (`ekey_...`).

    - `region: string`

      The code of the region that retired the key.

  - `status: map[BetaGoogleManagedCMEKRegionStatus]`

    Each region's status for the control, keyed by region code. A region that is not offered to your organization may have no entry. Anthropic may add regions.

    - `BetaGoogleManagedCMEKRegionNotConfigured object`

      No key is set for this region.

      - `type: "not_configured"`

      - `effective_external_key_id: string or null`

        The ID of the External Key that the region applies now (`ekey_...`). While a replacement key is `pending` or `failed`, this is the previous key. `null` when the region applies no key.

    - `BetaGoogleManagedCMEKRegionPending object`

      The region is validating the configured key, or the key has passed validation and the region has not started to apply it.

      - `type: "pending"`

      - `effective_external_key_id: string or null`

        The ID of the External Key that the region applies now (`ekey_...`). While a replacement key is `pending` or `failed`, this is the previous key. `null` when the region applies no key.

      - `error: string or null`

        Why the latest validation attempt failed. `null` when no attempt has failed.

    - `BetaGoogleManagedCMEKRegionActive object`

      The configured key passed validation, and the region applies it.

      - `type: "active"`

      - `effective_external_key_id: string or null`

        The ID of the External Key that the region applies now (`ekey_...`). While a replacement key is `pending` or `failed`, this is the previous key. `null` when the region applies no key.

      - `error: string or null`

        Why Google Cloud KMS refused the region's latest use of the key. `null` when the region has no refusal to report. A `null` does not mean that the key works.

      - `last_checked_at: string or null`

        When the region last got a successful answer from Google Cloud KMS for the key, in RFC 3339 format. `null` when it has none to report.

        format: date-time

      - `validated_at: string`

        When the status last became `active`, in RFC 3339 format.

        format: date-time

    - `BetaGoogleManagedCMEKRegionFailed object`

      The region stopped retrying validation before the configured key passed. To restart validation, send the region a key again. It can be the same key.

      - `type: "failed"`

      - `effective_external_key_id: string or null`

        The ID of the External Key that the region applies now (`ekey_...`). While a replacement key is `pending` or `failed`, this is the previous key. `null` when the region applies no key.

      - `error: string`

        Why the region cannot use the configured key.

    - `BetaGoogleManagedCMEKRegionSuspended object`

      Anthropic has withdrawn or paused its approval of customer-managed keys for this profile, so the region does not apply the control.

      - `type: "suspended"`

      - `effective_external_key_id: string or null`

        The ID of the External Key that the region applies now (`ekey_...`). While a replacement key is `pending` or `failed`, this is the previous key. `null` when the region applies no key.
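
The configured key (`external_key_ids`) and the applied key (`effective_external_key_id`) can differ during a replacement. A minimal sketch of comparing them for one region, assuming a hypothetical `key_rollout_state` helper and an empty string in place of `null` or a missing entry:

```bash
# Hypothetical helper. Arguments: configured key ID, then effective key ID.
# Assumption: an empty string stands for null or a missing map entry.
key_rollout_state() {
  if [ -z "$1" ] && [ -z "$2" ]; then
    echo "no key"
  elif [ "$1" = "$2" ]; then
    echo "configured key applied"
  elif [ -z "$2" ]; then
    # A key is configured, but the region applies none.
    echo "configured key not applied"
  else
    # For example, a replacement key is still pending or has failed.
    echo "previous key applied"
  fi
}

# Placeholder key IDs.
key_rollout_state ekey_new ekey_old   # prints "previous key applied"
```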

### Beta Google Managed CMEK Enabled Params

- `BetaGoogleManagedCMEKEnabledParams object`

  Turns the control on, or changes its keys while it is on.

  - `type: "enabled"`

  - `external_key_ids: optional map[string] or null`

    The External Key to use in each region, keyed by region code, such as `us` or `eu`. An External Key ID (`ekey_...`) sets that region's key, `null` removes it, and a region you leave out keeps its key. While the control is on, at least one region must have a key.

### Beta Google Managed CMEK Region Active

- `BetaGoogleManagedCMEKRegionActive object`

  The configured key passed validation, and the region applies it.

  - `type: "active"`

  - `effective_external_key_id: string or null`

    The ID of the External Key that the region applies now (`ekey_...`). While a replacement key is `pending` or `failed`, this is the previous key. `null` when the region applies no key.

  - `error: string or null`

    Why Google Cloud KMS refused the region's latest use of the key. `null` when the region has no refusal to report. A `null` does not mean that the key works.

  - `last_checked_at: string or null`

    When the region last got a successful answer from Google Cloud KMS for the key, in RFC 3339 format. `null` when it has none to report.

    format: date-time

  - `validated_at: string`

    When the status last became `active`, in RFC 3339 format.

    format: date-time
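
Since a `null` `error` does not mean that the key works, a health check could also look at how recent `last_checked_at` is. In this sketch the helper names, the labels, and the cutoff are assumptions, an empty string stands for `null`, and timestamps are assumed to be in UTC.

```bash
# Hypothetical helper: turn a UTC RFC 3339 timestamp into a comparable number.
to_number() {
  printf '%s' "$1" | cut -c1-19 | tr -cd '0-9'
}

# Hypothetical helper. Arguments: error, last_checked_at, cutoff timestamp.
active_key_health() {
  if [ -n "$1" ]; then
    echo "refused: $1"
  elif [ -z "$2" ]; then
    # No refusal and no successful answer, so nothing confirms the key.
    echo "unconfirmed"
  elif [ "$(to_number "$2")" -lt "$(to_number "$3")" ]; then
    echo "stale"
  else
    echo "recently confirmed"
  fi
}

# Placeholder timestamps.
active_key_health "" 2026-08-01T00:00:00Z 2026-08-30T00:00:00Z   # prints "stale"
```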

### Beta Google Managed CMEK Region Failed

- `BetaGoogleManagedCMEKRegionFailed object`

  The region stopped retrying validation before the configured key passed. To restart validation, send the region a key again. It can be the same key.

  - `type: "failed"`

  - `effective_external_key_id: string or null`

    The ID of the External Key that the region applies now (`ekey_...`). While a replacement key is `pending` or `failed`, this is the previous key. `null` when the region applies no key.

  - `error: string`

    Why the region cannot use the configured key.
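
Restarting validation is an update that names only the failed region, so other regions keep their keys. A sketch, assuming the URL and headers from the update example on this page and a hypothetical `restart_key_validation` helper:

```bash
# Hypothetical helper. Arguments: profile ID, region code, External Key ID.
# The key can be the same one that failed.
restart_key_validation() {
  body=$(printf '{"cmek": {"type": "enabled", "external_key_ids": {"%s": "%s"}}}' "$2" "$3")
  curl --silent --show-error --fail \
      "https://api.anthropic.com/v1/user_profiles/$1/providers/google/data_controls" \
      -H 'Content-Type: application/json' \
      -H 'anthropic-version: 2026-10-21' \
      -H 'anthropic-beta: user-profiles-2026-09-04,google-managed-data-controls-2026-09-01' \
      -H "Authorization: Bearer $ANTHROPIC_API_KEY" \
      -d "$body"
}

# Usage: restart_key_validation "$USER_PROFILE_ID" us ekey_01SDCCSbTxrXDpWc1phhtcfK
```

Fixing the cause reported in `error` first makes it less likely that the region fails again for the same reason.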

### Beta Google Managed CMEK Region Not Configured

- `BetaGoogleManagedCMEKRegionNotConfigured object`

  No key is set for this region.

  - `type: "not_configured"`

  - `effective_external_key_id: string or null`

    The ID of the External Key that the region applies now (`ekey_...`). While a replacement key is `pending` or `failed`, this is the previous key. `null` when the region applies no key.

### Beta Google Managed CMEK Region Pending

- `BetaGoogleManagedCMEKRegionPending object`

  The region is validating the configured key, or the key has passed validation and the region has not started to apply it.

  - `type: "pending"`

  - `effective_external_key_id: string or null`

    The ID of the External Key that the region applies now (`ekey_...`). While a replacement key is `pending` or `failed`, this is the previous key. `null` when the region applies no key.

  - `error: string or null`

    Why the latest validation attempt failed. `null` when no attempt has failed.
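
One way to wait for a region to leave `pending` is to poll the GET endpoint. This sketch assumes `jq` is installed. The helper names, the 10-second interval, and the 30-attempt limit are arbitrary choices, not documented values.

```bash
# Hypothetical helper: print the cmek status type for profile $1 in region $2.
# Prints "absent" when the control is off or the region has no entry.
cmek_status_type() {
  curl --silent --show-error --fail \
      "https://api.anthropic.com/v1/user_profiles/$1/providers/google/data_controls" \
      -H 'anthropic-version: 2026-10-21' \
      -H 'anthropic-beta: user-profiles-2026-09-04,google-managed-data-controls-2026-09-01' \
      -H "Authorization: Bearer $ANTHROPIC_API_KEY" |
    jq -r --arg r "$2" '.cmek.status[$r].type // "absent"'
}

# Hypothetical helper. Arguments: profile ID, region code, optional attempt limit.
# Returns 0 once the status is not pending, 1 on timeout, 2 if the read failed.
wait_until_settled() {
  attempt=0
  while [ "$attempt" -lt "${3:-30}" ]; do
    state=$(cmek_status_type "$1" "$2")
    [ -n "$state" ] || return 2
    if [ "$state" != pending ]; then
      echo "$state"
      return 0
    fi
    attempt=$((attempt + 1))
    sleep "${POLL_SECONDS:-10}"   # assumed interval
  done
  echo pending
  return 1
}

# Usage: wait_until_settled "$USER_PROFILE_ID" us
```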

### Beta Google Managed CMEK Region Status

- `BetaGoogleManagedCMEKRegionStatus = BetaGoogleManagedCMEKRegionNotConfigured or BetaGoogleManagedCMEKRegionPending or BetaGoogleManagedCMEKRegionActive or 2 more`

  One region's status for the `cmek` control, discriminated by `type`.

  - `BetaGoogleManagedCMEKRegionNotConfigured object`

    No key is set for this region.

    - `type: "not_configured"`

    - `effective_external_key_id: string or null`

      The ID of the External Key that the region applies now (`ekey_...`). While a replacement key is `pending` or `failed`, this is the previous key. `null` when the region applies no key.

  - `BetaGoogleManagedCMEKRegionPending object`

    The region is validating the configured key, or the key has passed validation and the region has not started to apply it.

    - `type: "pending"`

    - `effective_external_key_id: string or null`

      The ID of the External Key that the region applies now (`ekey_...`). While a replacement key is `pending` or `failed`, this is the previous key. `null` when the region applies no key.

    - `error: string or null`

      Why the latest validation attempt failed. `null` when no attempt has failed.

  - `BetaGoogleManagedCMEKRegionActive object`

    The configured key passed validation, and the region applies it.

    - `type: "active"`

    - `effective_external_key_id: string or null`

      The ID of the External Key that the region applies now (`ekey_...`). While a replacement key is `pending` or `failed`, this is the previous key. `null` when the region applies no key.

    - `error: string or null`

      Why Google Cloud KMS refused the region's latest use of the key. `null` when the region has no refusal to report. A `null` does not mean that the key works.

    - `last_checked_at: string or null`

      When the region last got a successful answer from Google Cloud KMS for the key, in RFC 3339 format. `null` when it has none to report.

      format: date-time

    - `validated_at: string`

      When the status last became `active`, in RFC 3339 format.

      format: date-time

  - `BetaGoogleManagedCMEKRegionFailed object`

    The region stopped retrying validation before the configured key passed. To restart validation, send the region a key again. It can be the same key.

    - `type: "failed"`

    - `effective_external_key_id: string or null`

      The ID of the External Key that the region applies now (`ekey_...`). While a replacement key is `pending` or `failed`, this is the previous key. `null` when the region applies no key.

    - `error: string`

      Why the region cannot use the configured key.

  - `BetaGoogleManagedCMEKRegionSuspended object`

    Anthropic has withdrawn or paused its approval of customer-managed keys for this profile, so the region does not apply the control.

    - `type: "suspended"`

    - `effective_external_key_id: string or null`

      The ID of the External Key that the region applies now (`ekey_...`). While a replacement key is `pending` or `failed`, this is the previous key. `null` when the region applies no key.
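
A monitor might branch on `type` and, for the variants that carry it, on `error`. The `cmek_alert_level` helper and its levels (`ok`, `info`, `warn`, `alert`) are assumptions of this sketch, and an empty string stands for a `null` `error`.

```bash
# Hypothetical helper. Arguments: status type, then error (empty for null).
cmek_alert_level() {
  case "$1" in
    not_configured) echo info ;;
    pending)
      # An error here means the latest validation attempt failed.
      if [ -n "${2:-}" ]; then echo warn; else echo info; fi
      ;;
    active)
      # An error here means Cloud KMS refused the latest use of the key.
      if [ -n "${2:-}" ]; then echo alert; else echo ok; fi
      ;;
    failed|suspended) echo alert ;;
    # Surface any value this sketch does not recognize.
    *) echo warn ;;
  esac
}

cmek_alert_level pending ""   # prints "info"
```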

### Beta Google Managed CMEK Region Suspended

- `BetaGoogleManagedCMEKRegionSuspended object`

  Anthropic has withdrawn or paused its approval of customer-managed keys for this profile, so the region does not apply the control.

  - `type: "suspended"`

  - `effective_external_key_id: string or null`

    The ID of the External Key that the region applies now (`ekey_...`). While a replacement key is `pending` or `failed`, this is the previous key. `null` when the region applies no key.

### Beta Google Managed Data Controls
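
This object keys its settings by region code, and its description states how Google endpoints map to those codes. A minimal sketch of that mapping, assuming a hypothetical `region_for_location` helper and the labels `us`, `eu`, and `global` as this sketch's own names for the multi-region and global endpoints:

```bash
# Hypothetical helper: print the region code for a Google endpoint location.
# Assumption: "us", "eu", and "global" label the non-regional endpoints.
region_for_location() {
  case "$1" in
    global)          echo global ;;
    us|us-*)         echo us ;;
    eu|europe-*)     echo eu ;;
    asia-southeast1) echo sg ;;
    # Anthropic may add regions, so report unmapped locations instead of guessing.
    *) echo "no known region code for $1" >&2; return 1 ;;
  esac
}

region_for_location europe-west1   # prints "eu"
```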

- `BetaGoogleManagedDataControls object`

  A user profile's encryption key and storage bucket settings for Claude on Google Cloud's Agent Platform. Every user profile has one of these objects. You can read and update it, but not create or delete it.

  Keys and buckets are set for each region. A request's region depends on the Google endpoint it is sent to:

  - `us` is the US multi-region endpoint and the regional endpoint of every location whose name starts with `us-`.

  - `eu` is the EU multi-region endpoint and the regional endpoint of every location whose name starts with `europe-`.

  - `sg` is the `asia-southeast1` regional endpoint.

  - `global` is the global endpoint, wherever Google serves the request.

  Anthropic may add regions.

  - `type: "google_managed_data_controls"`

    Object type. Always `google_managed_data_controls`.

  - `bucket_label_value: string`

    The label value that every bucket set up for this profile must have. It never changes.

  - `cmek: BetaGoogleManagedCMEKControl`

    The customer-managed encryption key control: the key in the end customer's Google Cloud KMS that is set for each region.

    - `BetaGoogleManagedCMEKDisabled object`

      The control is off and has no keys.

      - `type: "disabled"`

      - `retired_keys: array of BetaGoogleManagedRetiredKey`

        Keys that a region has retired, earliest `expires_at` first.

        - `expires_at: string`

          When this entry is removed, in RFC 3339 format.

          format: date-time

        - `external_key_id: string`

          The ID of the retired External Key (`ekey_...`).

        - `region: string`

          The code of the region that retired the key.

    - `BetaGoogleManagedCMEKEnabled object`

      The control is on and has a key for at least one region.

      - `type: "enabled"`

      - `external_key_ids: map[string]`

        The ID of the External Key configured for each region (`ekey_...`), keyed by region code. A region with no key is left out.

      - `retired_keys: array of BetaGoogleManagedRetiredKey`

        Keys that a region has retired, earliest `expires_at` first.

        - `expires_at: string`

          When this entry is removed, in RFC 3339 format.

          format: date-time

        - `external_key_id: string`

          The ID of the retired External Key (`ekey_...`).

        - `region: string`

          The code of the region that retired the key.

      - `status: map[BetaGoogleManagedCMEKRegionStatus]`

        Each region's status for the control, keyed by region code. A region that is not offered to your organization may have no entry. Anthropic may add regions.

        - `BetaGoogleManagedCMEKRegionNotConfigured object`

          No key is set for this region.

          - `type: "not_configured"`

          - `effective_external_key_id: string or null`

            The ID of the External Key that the region applies now (`ekey_...`). While a replacement key is `pending` or `failed`, this is the previous key. `null` when the region applies no key.

        - `BetaGoogleManagedCMEKRegionPending object`

          The region is validating the configured key, or the key has passed validation and the region has not started to apply it.

          - `type: "pending"`

          - `effective_external_key_id: string or null`

            The ID of the External Key that the region applies now (`ekey_...`). While a replacement key is `pending` or `failed`, this is the previous key. `null` when the region applies no key.

          - `error: string or null`

            Why the latest validation attempt failed. `null` when no attempt has failed.

        - `BetaGoogleManagedCMEKRegionActive object`

          The configured key passed validation, and the region applies it.

          - `type: "active"`

          - `effective_external_key_id: string or null`

            The ID of the External Key that the region applies now (`ekey_...`). While a replacement key is `pending` or `failed`, this is the previous key. `null` when the region applies no key.

          - `error: string or null`

            Why Google Cloud KMS refused the region's latest use of the key. `null` when the region has no refusal to report. A `null` does not mean that the key works.

          - `last_checked_at: string or null`

            When the region last got a successful answer from Google Cloud KMS for the key, in RFC 3339 format. `null` when it has none to report.

            format: date-time

          - `validated_at: string`

            When the status last became `active`, in RFC 3339 format.

            format: date-time

        - `BetaGoogleManagedCMEKRegionFailed object`

          The region stopped retrying validation before the configured key passed. To restart validation, send the region a key again. It can be the same key.

          - `type: "failed"`

          - `effective_external_key_id: string or null`

            The ID of the External Key that the region applies now (`ekey_...`). While a replacement key is `pending` or `failed`, this is the previous key. `null` when the region applies no key.

          - `error: string`

            Why the region cannot use the configured key.

        - `BetaGoogleManagedCMEKRegionSuspended object`

          Anthropic has withdrawn or paused its approval of customer-managed keys for this profile, so the region does not apply the control.

          - `type: "suspended"`

          - `effective_external_key_id: string or null`

            The ID of the External Key that the region applies now (`ekey_...`). While a replacement key is `pending` or `failed`, this is the previous key. `null` when the region applies no key.

  - `storage: BetaGoogleManagedStorageControl`

    The customer-owned storage control: the end customer's Cloud Storage bucket that is set for each region.

    - `BetaGoogleManagedStorageDisabled object`

      The control is off and has no buckets.

      - `type: "disabled"`

      - `retired_buckets: array of BetaGoogleManagedRetiredBucket`

        Buckets that a region has retired, earliest `expires_at` first.

        - `bucket_name: string`

          The bucket's Cloud Storage name.

        - `expires_at: string`

          When this entry is removed, in RFC 3339 format.

          format: date-time

        - `project_number: string`

          The number of the Google Cloud project that holds the bucket, in decimal.

        - `region: string`

          The code of the region that retired the bucket.

    - `BetaGoogleManagedStorageEnabled object`

      The control is on and has a bucket for at least one region.

      - `type: "enabled"`

      - `buckets: map[BetaGoogleManagedStorageBucket]`

        The bucket configured for each region, keyed by region code. A region with no bucket is left out.

        - `bucket_name: string`

          The bucket's Cloud Storage name.

        - `kms_key_name: string or null`

          The resource name of the Cloud KMS key that the bucket uses by default to encrypt objects. `null` until the region has confirmed the bucket, or when the bucket has no default key.

        - `location: string or null`

          The bucket's location, as Cloud Storage reports it. `null` until the region has confirmed the bucket.

        - `project_id: string or null`

          The ID of the Google Cloud project that holds the bucket. `null` until the region has confirmed the bucket.

        - `project_number: string`

          The number of the Google Cloud project that holds the bucket, in decimal.

      - `retired_buckets: array of BetaGoogleManagedRetiredBucket`

        Buckets that a region has retired, earliest `expires_at` first.

        - `bucket_name: string`

          The bucket's Cloud Storage name.

        - `expires_at: string`

          When this entry is removed, in RFC 3339 format.

          format: date-time

        - `project_number: string`

          The number of the Google Cloud project that holds the bucket, in decimal.

        - `region: string`

          The code of the region that retired the bucket.

      - `status: map[BetaGoogleManagedStorageRegionStatus]`

        Each region's status for the control, keyed by region code. A region that is not offered to your organization may have no entry. Anthropic may add regions.

        - `BetaGoogleManagedStorageRegionNotConfigured object`

          No bucket is set for this region.

          - `type: "not_configured"`

          - `effective_bucket: BetaGoogleManagedBucketReference or null`

            The bucket that the region applies now. While a replacement bucket is `pending` or `failed`, this is the previous bucket. `null` when the region applies no bucket.

            - `bucket_name: string`

              The bucket's Cloud Storage name.

            - `project_number: string`

              The number of the Google Cloud project that holds the bucket, in decimal.

        - `BetaGoogleManagedStorageRegionPending object`

          The region is verifying the configured bucket.

          - `type: "pending"`

          - `effective_bucket: BetaGoogleManagedBucketReference or null`

            The bucket that the region applies now. While a replacement bucket is `pending` or `failed`, this is the previous bucket. `null` when the region applies no bucket.

          - `failed_checks: array of BetaGoogleManagedStorageFailedCheck`

            The checks that failed in the latest reported verification attempt. Empty when none has failed.

            - `check: "label_mismatch" or "location_mismatch" or "encryption" or 8 more`

              Which check failed, such as `label_mismatch` or `grant_mismatch`. Anthropic may add values.

              - `"label_mismatch"`

              - `"location_mismatch"`

              - `"encryption"`

              - `"versioning"`

              - `"bucket_settings"`

              - `"lifecycle_rules"`

              - `"deletion_policy"`

              - `"grant_mismatch"`

              - `"kms_key_refused"`

              - `"probe_failed"`

              - `"project_not_verified"`

            - `message: string`

              What failed and, where the end customer can fix it, what to change.

            - `role: "ingest" or "read" or "maintenance" or 2 more or null`

              For a check that concerns one of the accounts Anthropic uses to reach the bucket, the kind of access that account has, such as `ingest`. `null` for any other check. Anthropic may add values.

              - `"ingest"`

              - `"read"`

              - `"maintenance"`

              - `"media_erasure"`

              - `"verify"`

        - `BetaGoogleManagedStorageRegionActive object`

          The configured bucket passed verification, and the region applies it.

          - `type: "active"`

          - `effective_bucket: BetaGoogleManagedBucketReference or null`

            The bucket that the region applies now. While a replacement bucket is `pending` or `failed`, this is the previous bucket. `null` when the region applies no bucket.

          - `failed_checks: array of BetaGoogleManagedStorageFailedCheck`

            The checks that failed in the latest reported daily verification. Empty when the verification passed.

            - `check: "label_mismatch" or "location_mismatch" or "encryption" or 8 more`

              Which check failed, such as `label_mismatch` or `grant_mismatch`. Anthropic may add values.

            - `message: string`

              What failed and, where the end customer can fix it, what to change.

            - `role: "ingest" or "read" or "maintenance" or 2 more or null`

              For a check that concerns one of the accounts Anthropic uses to reach the bucket, the kind of access that account has, such as `ingest`. `null` for any other check. Anthropic may add values.

          - `validated_at: string`

            When the status last became `active`, in RFC 3339 format.

            format: date-time

        - `BetaGoogleManagedStorageRegionFailed object`

          The region stopped retrying verification before the configured bucket passed. To restart verification, set a bucket for the region again. It can be the same bucket.

          - `type: "failed"`

          - `effective_bucket: BetaGoogleManagedBucketReference or null`

            The bucket that the region applies now. While a replacement bucket is `pending` or `failed`, this is the previous bucket. `null` when the region applies no bucket.

          - `failed_checks: array of BetaGoogleManagedStorageFailedCheck`

            The checks that failed in the last reported verification attempt.

            - `check: "label_mismatch" or "location_mismatch" or "encryption" or 8 more`

              Which check failed, such as `label_mismatch` or `grant_mismatch`. Anthropic may add values.

            - `message: string`

              What failed and, where the end customer can fix it, what to change.

            - `role: "ingest" or "read" or "maintenance" or 2 more or null`

              For a check that concerns one of the accounts Anthropic uses to reach the bucket, the kind of access that account has, such as `ingest`. `null` for any other check. Anthropic may add values.

        - `BetaGoogleManagedStorageRegionSuspended object`

          Anthropic has withdrawn or paused its approval of customer-owned storage for this profile, so the region does not apply the control.

          - `type: "suspended"`

          - `effective_bucket: BetaGoogleManagedBucketReference or null`

            The bucket that the region applies now. While a replacement bucket is `pending` or `failed`, this is the previous bucket. `null` when the region applies no bucket.

  - `updated_at: string`

    The last time an update changed a control or a region's status changed, in RFC 3339 format. A region entering or leaving `suspended`, a change to `last_checked_at` alone, and the removal of a retired entry do not change this value.

    format: date-time

  - `user_profile_id: string`

    The ID of the user profile that these controls belong to (`uprof_...`).
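
Because a region entering or leaving `suspended` does not change `updated_at`, comparing timestamps alone can miss that transition. The minimal sketch below compares suspension state as well. It assumes the storage control is returned under the key `storage`, covers only that control, and uses a hypothetical helper name (`change_signature`) with made-up, abbreviated sample data.

```python
def change_signature(controls: dict) -> tuple:
    """Hypothetical helper: differs when updated_at or the suspended set differs."""
    # Assumption: the storage control is returned under the key "storage".
    storage = controls["storage"]
    # Only an enabled control has a per-region status map.
    status = storage.get("status", {})
    suspended = frozenset(
        region for region, s in status.items() if s["type"] == "suspended"
    )
    return controls["updated_at"], suspended


# Made-up snapshots that share the same updated_at value.
before = {
    "updated_at": "2026-09-10T12:00:00Z",
    "storage": {"type": "enabled", "status": {"us": {"type": "active"}}},
}
after = {
    "updated_at": "2026-09-10T12:00:00Z",
    "storage": {"type": "enabled", "status": {"us": {"type": "suspended"}}},
}

changed = change_signature(before) != change_signature(after)
print(changed)  # True
```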

### Beta Google Managed Retired Bucket

- `BetaGoogleManagedRetiredBucket object`

  A bucket that a region has retired. Until `expires_at`, keep the bucket and Anthropic's access to it as they were when the bucket passed verification.

  - `bucket_name: string`

    The bucket's Cloud Storage name.

  - `expires_at: string`

    When this entry is removed, in RFC 3339 format.

    format: date-time

  - `project_number: string`

    The number of the Google Cloud project that holds the bucket, in decimal.

  - `region: string`

    The code of the region that retired the bucket.
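
The retention rule for a retired bucket comes down to comparing the current time with `expires_at`. A minimal sketch follows; the helper name `must_keep` and the sample values are hypothetical.

```python
from datetime import datetime, timezone


def must_keep(retired_bucket: dict, now: datetime) -> bool:
    """Hypothetical helper: True while the bucket and access must stay unchanged."""
    # Rewrite a trailing "Z" so older Python versions can parse the timestamp.
    expires_at = datetime.fromisoformat(
        retired_bucket["expires_at"].replace("Z", "+00:00")
    )
    return now < expires_at


# Made-up retired entry.
retired = {
    "bucket_name": "example-old-bucket",
    "expires_at": "2026-12-01T00:00:00Z",
    "project_number": "123456789012",
    "region": "us",
}

print(must_keep(retired, datetime(2026, 11, 1, tzinfo=timezone.utc)))  # True
```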

### Beta Google Managed Retired Key

- `BetaGoogleManagedRetiredKey object`

  A key that a region has retired. Keep the key usable until `expires_at`.

  - `expires_at: string`

    When this entry is removed, in RFC 3339 format.

    format: date-time

  - `external_key_id: string`

    The ID of the retired External Key (`ekey_...`).

  - `region: string`

    The code of the region that retired the key.
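
A client that tracks retired keys might compute, for each region and key ID, the `expires_at` it has to honor. The helper name and sample IDs are hypothetical.

```python
from datetime import datetime


def keep_usable_until(retired_keys: list) -> dict:
    """Hypothetical helper: map each region and key ID to its expires_at."""
    deadlines = {}
    for key in retired_keys:
        expires_at = datetime.fromisoformat(key["expires_at"].replace("Z", "+00:00"))
        key_id = key["external_key_id"]
        deadlines[(key["region"], key_id)] = expires_at
    return deadlines


# Made-up entries with placeholder key IDs.
retired_keys = [
    {"external_key_id": "ekey_example_1", "region": "us", "expires_at": "2026-10-01T00:00:00Z"},
    {"external_key_id": "ekey_example_2", "region": "eu", "expires_at": "2026-11-15T00:00:00Z"},
]

deadlines = keep_usable_until(retired_keys)
print(deadlines[("eu", "ekey_example_2")].date())  # 2026-11-15
```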

### Beta Google Managed Storage Bucket

- `BetaGoogleManagedStorageBucket object`

  The bucket configured for a region.

  - `bucket_name: string`

    The bucket's Cloud Storage name.

  - `kms_key_name: string or null`

    The resource name of the Cloud KMS key that the bucket uses by default to encrypt objects. `null` until the region has confirmed the bucket, or when the bucket has no default key.

  - `location: string or null`

    The bucket's location, as Cloud Storage reports it. `null` until the region has confirmed the bucket.

  - `project_id: string or null`

    The ID of the project that holds the bucket. `null` until the region has confirmed the bucket.

  - `project_number: string`

    The number of the Google Cloud project that holds the bucket, in decimal.
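
A `null` `kms_key_name` has two possible meanings, so it helps to check another field first. This minimal sketch assumes that a non-null `project_id` means the region has confirmed the bucket; the helper name, its return strings, and the sample data are hypothetical.

```python
def default_key_state(bucket: dict) -> str:
    """Hypothetical helper: explain what kms_key_name means for this bucket."""
    # Assumption: project_id is non-null once the region has confirmed the bucket.
    if bucket["project_id"] is None:
        return "unconfirmed"
    if bucket["kms_key_name"] is None:
        return "no default key"
    return "default key set"


# Made-up bucket that the region has not confirmed yet.
unconfirmed = {
    "bucket_name": "example-bucket",
    "kms_key_name": None,
    "location": None,
    "project_id": None,
    "project_number": "123456789012",
}
# The same bucket after confirmation, still without a default key.
confirmed = {**unconfirmed, "location": "US", "project_id": "example-project"}

print(default_key_state(unconfirmed))  # unconfirmed
print(default_key_state(confirmed))  # no default key
```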

### Beta Google Managed Storage Control

- `BetaGoogleManagedStorageControl = BetaGoogleManagedStorageDisabled or BetaGoogleManagedStorageEnabled`

  The customer-owned storage control, discriminated by `type`.

  - `BetaGoogleManagedStorageDisabled object`

    The control is off and has no buckets.

    - `type: "disabled"`

    - `retired_buckets: array of BetaGoogleManagedRetiredBucket`

      Buckets that a region has retired, earliest `expires_at` first.

      - `bucket_name: string`

        The bucket's Cloud Storage name.

      - `expires_at: string`

        When this entry is removed, in RFC 3339 format.

        format: date-time

      - `project_number: string`

        The number of the Google Cloud project that holds the bucket, in decimal.

      - `region: string`

        The code of the region that retired the bucket.

  - `BetaGoogleManagedStorageEnabled object`

    The control is on and has a bucket for at least one region.

    - `type: "enabled"`

    - `buckets: map[BetaGoogleManagedStorageBucket]`

      The bucket configured for each region, keyed by region code. A region with no bucket is left out.

      - `bucket_name: string`

        The bucket's Cloud Storage name.

      - `kms_key_name: string or null`

        The resource name of the Cloud KMS key that the bucket uses by default to encrypt objects. `null` until the region has confirmed the bucket, or when the bucket has no default key.

      - `location: string or null`

        The bucket's location, as Cloud Storage reports it. `null` until the region has confirmed the bucket.

      - `project_id: string or null`

        The ID of the project that holds the bucket. `null` until the region has confirmed the bucket.

      - `project_number: string`

        The number of the Google Cloud project that holds the bucket, in decimal.

    - `retired_buckets: array of BetaGoogleManagedRetiredBucket`

      Buckets that a region has retired, earliest `expires_at` first.

      - `bucket_name: string`

        The bucket's Cloud Storage name.

      - `expires_at: string`

        When this entry is removed, in RFC 3339 format.

        format: date-time

      - `project_number: string`

        The number of the Google Cloud project that holds the bucket, in decimal.

      - `region: string`

        The code of the region that retired the bucket.

    - `status: map[BetaGoogleManagedStorageRegionStatus]`

      Each region's status for the control, keyed by region code. A region that is not offered to your organization may have no entry, and Anthropic may add regions.

      - `BetaGoogleManagedStorageRegionNotConfigured object`

        No bucket is set for this region.

        - `type: "not_configured"`

        - `effective_bucket: BetaGoogleManagedBucketReference or null`

          The bucket that the region applies now. While a replacement bucket is `pending` or `failed`, this is the previous bucket. `null` when the region applies no bucket.

          - `bucket_name: string`

            The bucket's Cloud Storage name.

          - `project_number: string`

            The number of the Google Cloud project that holds the bucket, in decimal.

      - `BetaGoogleManagedStorageRegionPending object`

        The region is verifying the configured bucket.

        - `type: "pending"`

        - `effective_bucket: BetaGoogleManagedBucketReference or null`

          The bucket that the region applies now. While a replacement bucket is `pending` or `failed`, this is the previous bucket. `null` when the region applies no bucket.

        - `failed_checks: array of BetaGoogleManagedStorageFailedCheck`

          The checks that failed in the latest reported verification attempt. Empty when none has failed.

          - `check: "label_mismatch" or "location_mismatch" or "encryption" or 8 more`

            Which check failed, such as `label_mismatch` or `grant_mismatch`. Anthropic may add values.

            - `"label_mismatch"`

            - `"location_mismatch"`

            - `"encryption"`

            - `"versioning"`

            - `"bucket_settings"`

            - `"lifecycle_rules"`

            - `"deletion_policy"`

            - `"grant_mismatch"`

            - `"kms_key_refused"`

            - `"probe_failed"`

            - `"project_not_verified"`

          - `message: string`

            What failed and, where the end customer can fix it, what to change.

          - `role: "ingest" or "read" or "maintenance" or 2 more or null`

            For a check that concerns one of the accounts Anthropic uses to reach the bucket, the kind of access that account has, such as `ingest`. `null` for any other check. Anthropic may add values.

            - `"ingest"`

            - `"read"`

            - `"maintenance"`

            - `"media_erasure"`

            - `"verify"`

      - `BetaGoogleManagedStorageRegionActive object`

        The configured bucket passed verification, and the region applies it.

        - `type: "active"`

        - `effective_bucket: BetaGoogleManagedBucketReference or null`

          The bucket that the region applies now. While a replacement bucket is `pending` or `failed`, this is the previous bucket. `null` when the region applies no bucket.

        - `failed_checks: array of BetaGoogleManagedStorageFailedCheck`

          The checks that failed in the latest reported daily verification. Empty when the verification passed.

          - `check: "label_mismatch" or "location_mismatch" or "encryption" or 8 more`

            Which check failed, such as `label_mismatch` or `grant_mismatch`. Anthropic may add values.

          - `message: string`

            What failed and, where the end customer can fix it, what to change.

          - `role: "ingest" or "read" or "maintenance" or 2 more or null`

            For a check that concerns one of the accounts Anthropic uses to reach the bucket, the kind of access that account has, such as `ingest`. `null` for any other check. Anthropic may add values.

        - `validated_at: string`

          When the status last became `active`, in RFC 3339 format.

          format: date-time

      - `BetaGoogleManagedStorageRegionFailed object`

        The region stopped retrying verification before the configured bucket passed. To restart verification, set a bucket for the region again. It can be the same bucket.

        - `type: "failed"`

        - `effective_bucket: BetaGoogleManagedBucketReference or null`

          The bucket that the region applies now. While a replacement bucket is `pending` or `failed`, this is the previous bucket. `null` when the region applies no bucket.

        - `failed_checks: array of BetaGoogleManagedStorageFailedCheck`

          The checks that failed in the last reported verification attempt.

          - `check: "label_mismatch" or "location_mismatch" or "encryption" or 8 more`

            Which check failed, such as `label_mismatch` or `grant_mismatch`. Anthropic may add values.

          - `message: string`

            What failed and, where the end customer can fix it, what to change.

          - `role: "ingest" or "read" or "maintenance" or 2 more or null`

            For a check that concerns one of the accounts Anthropic uses to reach the bucket, the kind of access that account has, such as `ingest`. `null` for any other check. Anthropic may add values.

      - `BetaGoogleManagedStorageRegionSuspended object`

        Anthropic has withdrawn or paused its approval of customer-owned storage for this profile, so the region does not apply the control.

        - `type: "suspended"`

        - `effective_bucket: BetaGoogleManagedBucketReference or null`

          The bucket that the region applies now. While a replacement bucket is `pending` or `failed`, this is the previous bucket. `null` when the region applies no bucket.
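
The two variants carry different fields, so a client would typically branch on `type` before reading them. A minimal sketch, with a hypothetical helper name and made-up sample data abbreviated to the fields it reads:

```python
from collections import Counter


def summarize_storage(control: dict) -> str:
    """Hypothetical helper: one-line summary of the storage control."""
    if control["type"] == "disabled":
        # A disabled control has no buckets or status map, only retired buckets.
        return f"off, {len(control['retired_buckets'])} retired bucket(s)"
    if control["type"] == "enabled":
        # Count regions per status type without hard-coding region codes.
        counts = Counter(s["type"] for s in control["status"].values())
        parts = ", ".join(f"{n} {kind}" for kind, n in sorted(counts.items()))
        return f"on: {parts}"
    raise ValueError(f"unexpected control type: {control['type']}")


# Made-up, abbreviated samples.
enabled = {
    "type": "enabled",
    "status": {"us": {"type": "active"}, "eu": {"type": "not_configured"}},
}
disabled = {"type": "disabled", "retired_buckets": []}

print(summarize_storage(enabled))  # on: 1 active, 1 not_configured
print(summarize_storage(disabled))  # off, 0 retired bucket(s)
```

Iterating over `status` rather than a fixed list of regions keeps the code working if Anthropic adds regions.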

### Beta Google Managed Storage Control Params

- `BetaGoogleManagedStorageControlParams = BetaGoogleManagedStorageDisabledParams or BetaGoogleManagedStorageEnabledParams`

  How to set the `storage` control, discriminated by `type`.

  - `BetaGoogleManagedStorageDisabledParams object`

    Turns the control off and removes every region's bucket.

    - `type: "disabled"`

  - `BetaGoogleManagedStorageEnabledParams object`

    Turns the control on, or changes its buckets while it is on.

    - `type: "enabled"`

    - `buckets: optional map[BetaGoogleManagedBucketReference]`

      The bucket to use in each region, keyed by region code, such as `us` or `eu`. An object with `project_number` and `bucket_name` sets that region's bucket, `null` removes it, and a region you leave out keeps its bucket. A bucket can serve only one region. While the control is on, at least one region must have a bucket.

      - `bucket_name: string`

        The bucket's Cloud Storage name.

      - `project_number: string`

        The number of the Google Cloud project that holds the bucket, in decimal.
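
The sketch below builds each variant of the params object and serializes it, showing that Python's `None` becomes the JSON `null` that removes a region's bucket. The helper names, bucket name, and project number are hypothetical, and only the params object is shown, not a full request.

```python
import json


def disable_storage() -> dict:
    """Hypothetical helper: turn the control off."""
    return {"type": "disabled"}


def enable_storage(buckets: dict) -> dict:
    """Hypothetical helper: turn the control on or change its buckets."""
    return {"type": "enabled", "buckets": buckets}


# Set a made-up bucket for "us" and remove the bucket for "eu".
params = enable_storage(
    {
        "us": {"project_number": "123456789012", "bucket_name": "example-us-bucket"},
        "eu": None,
    }
)

body = json.dumps(params)
print(body)
print(json.dumps(disable_storage()))  # {"type": "disabled"}
```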

### Beta Google Managed Storage Disabled

- `BetaGoogleManagedStorageDisabled object`

  The control is off and has no buckets.

  - `type: "disabled"`

  - `retired_buckets: array of BetaGoogleManagedRetiredBucket`

    Buckets that a region has retired, earliest `expires_at` first.

    - `bucket_name: string`

      The bucket's Cloud Storage name.

    - `expires_at: string`

      When this entry is removed, in RFC 3339 format.

      format: date-time

    - `project_number: string`

      The number of the Google Cloud project that holds the bucket, in decimal.

    - `region: string`

      The code of the region that retired the bucket.
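
A disabled control can still list retired buckets, and because the list is ordered earliest `expires_at` first, the first entry is the next to expire. A minimal sketch, with a hypothetical helper name and made-up data:

```python
from typing import Optional


def next_to_expire(control: dict) -> Optional[str]:
    """Hypothetical helper: name of the retired bucket that expires first."""
    retired = control["retired_buckets"]
    # The list is already sorted by expires_at, earliest first.
    return retired[0]["bucket_name"] if retired else None


# Made-up disabled control with two retired buckets.
control = {
    "type": "disabled",
    "retired_buckets": [
        {"bucket_name": "example-eu", "expires_at": "2026-10-01T00:00:00Z",
         "project_number": "123456789012", "region": "eu"},
        {"bucket_name": "example-us", "expires_at": "2026-11-01T00:00:00Z",
         "project_number": "123456789012", "region": "us"},
    ],
}

print(next_to_expire(control))  # example-eu
```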

### Beta Google Managed Storage Disabled Params

- `BetaGoogleManagedStorageDisabledParams object`

  Turns the control off and removes every region's bucket.

  - `type: "disabled"`

### Beta Google Managed Storage Enabled

- `BetaGoogleManagedStorageEnabled object`

  The control is on and has a bucket for at least one region.

  - `type: "enabled"`

  - `buckets: map[BetaGoogleManagedStorageBucket]`

    The bucket configured for each region, keyed by region code. A region with no bucket is left out.

    - `bucket_name: string`

      The bucket's Cloud Storage name.

    - `kms_key_name: string or null`

      The resource name of the Cloud KMS key that the bucket uses by default to encrypt objects. `null` until the region has confirmed the bucket, or when the bucket has no default key.

    - `location: string or null`

      The bucket's location, as Cloud Storage reports it. `null` until the region has confirmed the bucket.

    - `project_id: string or null`

      The ID of the project that holds the bucket. `null` until the region has confirmed the bucket.

    - `project_number: string`

      The number of the Google Cloud project that holds the bucket, in decimal.

  - `retired_buckets: array of BetaGoogleManagedRetiredBucket`

    Buckets that a region has retired, earliest `expires_at` first.

    - `bucket_name: string`

      The bucket's Cloud Storage name.

    - `expires_at: string`

      When this entry is removed, in RFC 3339 format.

      format: date-time

    - `project_number: string`

      The number of the Google Cloud project that holds the bucket, in decimal.

    - `region: string`

      The code of the region that retired the bucket.

  - `status: map[BetaGoogleManagedStorageRegionStatus]`

    Each region's status for the control, keyed by region code. A region that is not offered to your organization may have no entry, and Anthropic may add regions.

    - `BetaGoogleManagedStorageRegionNotConfigured object`

      No bucket is set for this region.

      - `type: "not_configured"`

      - `effective_bucket: BetaGoogleManagedBucketReference or null`

        The bucket that the region applies now. While a replacement bucket is `pending` or `failed`, this is the previous bucket. `null` when the region applies no bucket.

        - `bucket_name: string`

          The bucket's Cloud Storage name.

        - `project_number: string`

          The number of the Google Cloud project that holds the bucket, in decimal.

    - `BetaGoogleManagedStorageRegionPending object`

      The region is verifying the configured bucket.

      - `type: "pending"`

      - `effective_bucket: BetaGoogleManagedBucketReference or null`

        The bucket that the region applies now. While a replacement bucket is `pending` or `failed`, this is the previous bucket. `null` when the region applies no bucket.

      - `failed_checks: array of BetaGoogleManagedStorageFailedCheck`

        The checks that failed in the latest reported verification attempt. Empty when none has failed.

        - `check: "label_mismatch" or "location_mismatch" or "encryption" or 8 more`

          Which check failed, such as `label_mismatch` or `grant_mismatch`. Anthropic may add values.

          - `"label_mismatch"`

          - `"location_mismatch"`

          - `"encryption"`

          - `"versioning"`

          - `"bucket_settings"`

          - `"lifecycle_rules"`

          - `"deletion_policy"`

          - `"grant_mismatch"`

          - `"kms_key_refused"`

          - `"probe_failed"`

          - `"project_not_verified"`

        - `message: string`

          What failed and, where the end customer can fix it, what to change.

        - `role: "ingest" or "read" or "maintenance" or 2 more or null`

          For a check that concerns one of the accounts Anthropic uses to reach the bucket, the kind of access that account has, such as `ingest`. `null` for any other check. Anthropic may add values.

          - `"ingest"`

          - `"read"`

          - `"maintenance"`

          - `"media_erasure"`

          - `"verify"`

    - `BetaGoogleManagedStorageRegionActive object`

      The configured bucket passed verification, and the region applies it.

      - `type: "active"`

      - `effective_bucket: BetaGoogleManagedBucketReference or null`

        The bucket that the region applies now. While a replacement bucket is `pending` or `failed`, this is the previous bucket. `null` when the region applies no bucket.

      - `failed_checks: array of BetaGoogleManagedStorageFailedCheck`

        The checks that failed in the latest reported daily verification. Empty when the verification passed.

        - `check: "label_mismatch" or "location_mismatch" or "encryption" or 8 more`

          Which check failed, such as `label_mismatch` or `grant_mismatch`. Anthropic may add values.

        - `message: string`

          What failed and, where the end customer can fix it, what to change.

        - `role: "ingest" or "read" or "maintenance" or 2 more or null`

          For a check that concerns one of the accounts Anthropic uses to reach the bucket, the kind of access that account has, such as `ingest`. `null` for any other check. Anthropic may add values.

      - `validated_at: string`

        When the status last became `active`, in RFC 3339 format.

        format: date-time

    - `BetaGoogleManagedStorageRegionFailed object`

      The region stopped retrying verification before the configured bucket passed. To restart verification, set a bucket for the region again. It can be the same bucket.

      - `type: "failed"`

      - `effective_bucket: BetaGoogleManagedBucketReference or null`

        The bucket that the region applies now. While a replacement bucket is `pending` or `failed`, this is the previous bucket. `null` when the region applies no bucket.

      - `failed_checks: array of BetaGoogleManagedStorageFailedCheck`

        The checks that failed in the last reported verification attempt.

        - `check: "label_mismatch" or "location_mismatch" or "encryption" or 8 more`

          Which check failed, such as `label_mismatch` or `grant_mismatch`. Anthropic may add values.

        - `message: string`

          What failed and, where the end customer can fix it, what to change.

        - `role: "ingest" or "read" or "maintenance" or 2 more or null`

          For a check that concerns one of the accounts Anthropic uses to reach the bucket, the kind of access that account has, such as `ingest`. `null` for any other check. Anthropic may add values.

    - `BetaGoogleManagedStorageRegionSuspended object`

      Anthropic has withdrawn or paused its approval of customer-owned storage for this profile, so the region does not apply the control.

      - `type: "suspended"`

      - `effective_bucket: BetaGoogleManagedBucketReference or null`

        The bucket that the region applies now. While a replacement bucket is `pending` or `failed`, this is the previous bucket. `null` when the region applies no bucket.
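
The configured bucket (`buckets`) and the bucket a region applies (`effective_bucket`) can differ during a replacement. This minimal sketch joins the two maps by region code; the helper name and the abbreviated sample data are hypothetical.

```python
def compare_buckets(control: dict) -> dict:
    """Hypothetical helper: region -> (status, configured name, effective name)."""
    rows = {}
    for region, status in control["status"].items():
        # A region with no bucket is left out of "buckets", so use get().
        configured = control["buckets"].get(region)
        effective = status["effective_bucket"]
        rows[region] = (
            status["type"],
            configured["bucket_name"] if configured else None,
            effective["bucket_name"] if effective else None,
        )
    return rows


# Made-up control in which "us" is replacing its bucket.
control = {
    "type": "enabled",
    "buckets": {"us": {"bucket_name": "example-new"}},
    "status": {
        "us": {"type": "pending", "effective_bucket": {"bucket_name": "example-old"}},
        "eu": {"type": "not_configured", "effective_bucket": None},
    },
}

rows = compare_buckets(control)
print(rows["us"])  # ('pending', 'example-new', 'example-old')
print(rows["eu"])  # ('not_configured', None, None)
```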

### Beta Google Managed Storage Enabled Params

- `BetaGoogleManagedStorageEnabledParams object`

  Turns the control on, or changes its buckets while it is on.

  - `type: "enabled"`

  - `buckets: optional map[BetaGoogleManagedBucketReference]`

    The bucket to use in each region, keyed by region code, such as `us` or `eu`. An object with `project_number` and `bucket_name` sets that region's bucket, `null` removes it, and a region you leave out keeps its bucket. A bucket can serve only one region. While the control is on, at least one region must have a bucket.

    - `bucket_name: string`

      The bucket's Cloud Storage name.

    - `project_number: string`

      The number of the Google Cloud project that holds the bucket, in decimal.
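
The rules for `buckets` (set, remove, keep, plus the two constraints) can be modeled locally to preview an update before sending it. This is a sketch of those rules as described above, not the server's implementation; the helper name, error messages, and sample values are hypothetical, and it assumes a bucket is identified by `bucket_name`.

```python
def preview_buckets(current: dict, update: dict) -> dict:
    """Hypothetical helper: apply the documented update rules to a copy."""
    result = dict(current)  # Regions left out of the update keep their bucket.
    for region, bucket in update.items():
        if bucket is None:
            result.pop(region, None)  # null removes the region's bucket.
        else:
            result[region] = bucket  # An object sets the region's bucket.
    if not result:
        raise ValueError("at least one region must have a bucket")
    # Assumption: bucket_name alone identifies a bucket.
    names = [b["bucket_name"] for b in result.values()]
    if len(names) != len(set(names)):
        raise ValueError("a bucket can serve only one region")
    return result


# Made-up current configuration.
current = {
    "us": {"project_number": "123456789012", "bucket_name": "example-us"},
    "eu": {"project_number": "123456789012", "bucket_name": "example-eu"},
}

preview = preview_buckets(current, {"eu": None})
print(sorted(preview))  # ['us']
```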

### Beta Google Managed Storage Failed Check

- `BetaGoogleManagedStorageFailedCheck object`

  One check that failed in a verification attempt.

  - `check: "label_mismatch" or "location_mismatch" or "encryption" or 8 more`

    Which check failed, such as `label_mismatch` or `grant_mismatch`. Anthropic may add values.

    - `"label_mismatch"`

    - `"location_mismatch"`

    - `"encryption"`

    - `"versioning"`

    - `"bucket_settings"`

    - `"lifecycle_rules"`

    - `"deletion_policy"`

    - `"grant_mismatch"`

    - `"kms_key_refused"`

    - `"probe_failed"`

    - `"project_not_verified"`

  - `message: string`

    What failed and, where the end customer can fix it, what to change.

  - `role: "ingest" or "read" or "maintenance" or 2 more or null`

    For a check that concerns one of the accounts Anthropic uses to reach the bucket, the kind of access that account has, such as `ingest`. `null` for any other check. Anthropic may add values.

    - `"ingest"`

    - `"read"`

    - `"maintenance"`

    - `"media_erasure"`

    - `"verify"`
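
Since Anthropic may add values for `check` and `role`, treating them as open strings is safer than matching against a closed set. A minimal sketch follows; the helper name, the output format, and the sample messages are hypothetical and are not real API messages.

```python
def format_failed_check(failed: dict) -> str:
    """Hypothetical helper: render a failed check without rejecting new values."""
    # role is null unless the check concerns one of Anthropic's accounts.
    suffix = f" ({failed['role']})" if failed["role"] is not None else ""
    return f"{failed['check']}{suffix}: {failed['message']}"


# Made-up checks with placeholder messages.
with_role = {"check": "grant_mismatch", "role": "ingest", "message": "example message"}
without_role = {"check": "versioning", "role": None, "message": "example message"}

print(format_failed_check(with_role))  # grant_mismatch (ingest): example message
print(format_failed_check(without_role))  # versioning: example message
```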

### Beta Google Managed Storage Region Active

- `BetaGoogleManagedStorageRegionActive object`

  The configured bucket passed verification, and the region applies it.

  - `type: "active"`

  - `effective_bucket: BetaGoogleManagedBucketReference or null`

    The bucket that the region applies now. While a replacement bucket is `pending` or `failed`, this is the previous bucket. `null` when the region applies no bucket.

    - `bucket_name: string`

      The bucket's Cloud Storage name.

    - `project_number: string`

      The number of the Google Cloud project that holds the bucket, in decimal.

  - `failed_checks: array of BetaGoogleManagedStorageFailedCheck`

    The checks that failed in the latest reported daily verification. Empty when the verification passed.

    - `check: "label_mismatch" or "location_mismatch" or "encryption" or 8 more`

      Which check failed, such as `label_mismatch` or `grant_mismatch`. Anthropic may add values.

      - `"label_mismatch"`

      - `"location_mismatch"`

      - `"encryption"`

      - `"versioning"`

      - `"bucket_settings"`

      - `"lifecycle_rules"`

      - `"deletion_policy"`

      - `"grant_mismatch"`

      - `"kms_key_refused"`

      - `"probe_failed"`

      - `"project_not_verified"`

    - `message: string`

      What failed and, where the end customer can fix it, what to change.

    - `role: "ingest" or "read" or "maintenance" or 2 more or null`

      For a check that concerns one of the accounts Anthropic uses to reach the bucket, the kind of access that account has, such as `ingest`. `null` for any other check. Anthropic may add values.

      - `"ingest"`

      - `"read"`

      - `"maintenance"`

      - `"media_erasure"`

      - `"verify"`

  - `validated_at: string`

    When the status last became `active`, in RFC 3339 format.

    format: date-time
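
An `active` region can still report checks that failed in its latest daily verification, so a monitor might look at `failed_checks` as well as `type`. A minimal sketch, with a hypothetical helper name and made-up, abbreviated data:

```python
def active_with_failures(status_by_region: dict) -> dict:
    """Hypothetical helper: failed check names for each active region that has any."""
    return {
        region: [failed["check"] for failed in status["failed_checks"]]
        for region, status in status_by_region.items()
        # An empty failed_checks list means the daily verification passed.
        if status["type"] == "active" and status["failed_checks"]
    }


# Made-up status map.
status_by_region = {
    "us": {"type": "active", "failed_checks": [{"check": "lifecycle_rules"}]},
    "eu": {"type": "active", "failed_checks": []},
}

print(active_with_failures(status_by_region))  # {'us': ['lifecycle_rules']}
```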

### Beta Google Managed Storage Region Failed

- `BetaGoogleManagedStorageRegionFailed object`

  The region stopped retrying verification before the configured bucket passed. To restart verification, set a bucket for the region again. It can be the same bucket.

  - `type: "failed"`

  - `effective_bucket: BetaGoogleManagedBucketReference or null`

    The bucket that the region applies now. While a replacement bucket is `pending` or `failed`, this is the previous bucket. `null` when the region applies no bucket.

    - `bucket_name: string`

      The bucket's Cloud Storage name.

    - `project_number: string`

      The number of the Google Cloud project that holds the bucket, in decimal.

  - `failed_checks: array of BetaGoogleManagedStorageFailedCheck`

    The checks that failed in the last reported verification attempt.

    - `check: "label_mismatch" or "location_mismatch" or "encryption" or 8 more`

      Which check failed, such as `label_mismatch` or `grant_mismatch`. Anthropic may add values.

      - `"label_mismatch"`

      - `"location_mismatch"`

      - `"encryption"`

      - `"versioning"`

      - `"bucket_settings"`

      - `"lifecycle_rules"`

      - `"deletion_policy"`

      - `"grant_mismatch"`

      - `"kms_key_refused"`

      - `"probe_failed"`

      - `"project_not_verified"`

    - `message: string`

      What failed and, where the end customer can fix it, what to change.

    - `role: "ingest" or "read" or "maintenance" or 2 more or null`

      For a check that concerns one of the accounts Anthropic uses to reach the bucket, the kind of access that account has, such as `ingest`. `null` for any other check. Anthropic may add values.

      - `"ingest"`

      - `"read"`

      - `"maintenance"`

      - `"media_erasure"`

      - `"verify"`
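
One way to restart verification is to resend each failed region's configured bucket in a `BetaGoogleManagedStorageEnabledParams` object. The sketch below builds only that object, assumes every `failed` region has an entry in `buckets`, and uses a hypothetical helper name with made-up, abbreviated data.

```python
def restart_params(control: dict) -> dict:
    """Hypothetical helper: resend the same bucket for every failed region."""
    buckets = {}
    for region, status in control["status"].items():
        if status["type"] != "failed":
            continue  # Regions left out of the update keep their bucket.
        # Assumption: a failed region always has a configured bucket.
        configured = control["buckets"][region]
        buckets[region] = {
            "project_number": configured["project_number"],
            "bucket_name": configured["bucket_name"],
        }
    return {"type": "enabled", "buckets": buckets}


# Made-up control in which only "eu" has failed.
control = {
    "buckets": {
        "us": {"project_number": "123456789012", "bucket_name": "example-us"},
        "eu": {"project_number": "123456789012", "bucket_name": "example-eu"},
    },
    "status": {"us": {"type": "active"}, "eu": {"type": "failed"}},
}

params = restart_params(control)
print(list(params["buckets"]))  # ['eu']
```

The configured bucket is used rather than `effective_bucket`, which points to the previous bucket while a replacement is `failed`.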

### Beta Google Managed Storage Region Not Configured

- `BetaGoogleManagedStorageRegionNotConfigured object`

  No bucket is set for this region.

  - `type: "not_configured"`

  - `effective_bucket: BetaGoogleManagedBucketReference or null`

    The bucket that the region applies now. While a replacement bucket is `pending` or `failed`, this is the previous bucket. `null` when the region applies no bucket.

    - `bucket_name: string`

      The bucket's Cloud Storage name.

    - `project_number: string`

      The number of the Google Cloud project that holds the bucket, in decimal.

### Beta Google Managed Storage Region Pending

- `BetaGoogleManagedStorageRegionPending object`

  The region is verifying the configured bucket.

  - `type: "pending"`

  - `effective_bucket: BetaGoogleManagedBucketReference or null`

    The bucket that the region applies now. While a replacement bucket is `pending` or `failed`, this is the previous bucket. `null` when the region applies no bucket.

    - `bucket_name: string`

      The bucket's Cloud Storage name.

    - `project_number: string`

      The number of the Google Cloud project that holds the bucket, in decimal.

  - `failed_checks: array of BetaGoogleManagedStorageFailedCheck`

    The checks that failed in the latest reported verification attempt. Empty when none has failed.

    - `check: "label_mismatch" or "location_mismatch" or "encryption" or 8 more`

      Which check failed, such as `label_mismatch` or `grant_mismatch`. Anthropic may add values.

      - `"label_mismatch"`

      - `"location_mismatch"`

      - `"encryption"`

      - `"versioning"`

      - `"bucket_settings"`

      - `"lifecycle_rules"`

      - `"deletion_policy"`

      - `"grant_mismatch"`

      - `"kms_key_refused"`

      - `"probe_failed"`

      - `"project_not_verified"`

    - `message: string`

      What failed and, where the end customer can fix it, what to change.

    - `role: "ingest" or "read" or "maintenance" or 2 more or null`

      For a check that concerns one of the accounts Anthropic uses to reach the bucket, the kind of access that account has, such as `ingest`. `null` for any other check. Anthropic may add values.

      - `"ingest"`

      - `"read"`

      - `"maintenance"`

      - `"media_erasure"`

      - `"verify"`
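
While a region is `pending`, `effective_bucket` shows which bucket is still applied and `failed_checks` shows what the latest attempt rejected. A minimal sketch that reports both, with a hypothetical helper name, output format, and sample data:

```python
def describe_pending(status: dict) -> str:
    """Hypothetical helper: describe a pending region."""
    effective = status["effective_bucket"]
    # effective_bucket is the previous bucket during a replacement, or null.
    applied = effective["bucket_name"] if effective else "no bucket"
    checks = [failed["check"] for failed in status["failed_checks"]]
    failures = ", ".join(checks) if checks else "none reported"
    return f"verifying; applying {applied}; failed checks: {failures}"


# Made-up, abbreviated pending status for a bucket replacement.
pending = {
    "type": "pending",
    "effective_bucket": {"bucket_name": "example-old"},
    "failed_checks": [{"check": "label_mismatch"}],
}

print(describe_pending(pending))
# verifying; applying example-old; failed checks: label_mismatch
```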

### Beta Google Managed Storage Region Status

- `BetaGoogleManagedStorageRegionStatus = BetaGoogleManagedStorageRegionNotConfigured or BetaGoogleManagedStorageRegionPending or BetaGoogleManagedStorageRegionActive or 2 more`

  One region's status for the `storage` control, discriminated by `type`.

  - `BetaGoogleManagedStorageRegionNotConfigured object`

    No bucket is set for this region.

    - `type: "not_configured"`

    - `effective_bucket: BetaGoogleManagedBucketReference or null`

      The bucket that the region applies now. While a replacement bucket is `pending` or `failed`, this is the previous bucket. `null` when the region applies no bucket.

      - `bucket_name: string`

        The bucket's Cloud Storage name.

      - `project_number: string`

        The number of the Google Cloud project that holds the bucket, in decimal.

  - `BetaGoogleManagedStorageRegionPending object`

    The region is verifying the configured bucket.

    - `type: "pending"`

    - `effective_bucket: BetaGoogleManagedBucketReference or null`

      The bucket that the region applies now. While a replacement bucket is `pending` or `failed`, this is the previous bucket. `null` when the region applies no bucket.

    - `failed_checks: array of BetaGoogleManagedStorageFailedCheck`

      The checks that failed in the latest reported verification attempt. Empty when no check has failed.

      - `check: "label_mismatch" or "location_mismatch" or "encryption" or 8 more`

        Which check failed, such as `label_mismatch` or `grant_mismatch`. Anthropic may add values.

        - `"label_mismatch"`

        - `"location_mismatch"`

        - `"encryption"`

        - `"versioning"`

        - `"bucket_settings"`

        - `"lifecycle_rules"`

        - `"deletion_policy"`

        - `"grant_mismatch"`

        - `"kms_key_refused"`

        - `"probe_failed"`

        - `"project_not_verified"`

      - `message: string`

        What failed and, where the end customer can fix it, what to change.

      - `role: "ingest" or "read" or "maintenance" or 2 more or null`

        For a check about one of the accounts that Anthropic uses to reach the bucket, the kind of access that account has, such as `ingest`. `null` for any other check. Anthropic may add values.

        - `"ingest"`

        - `"read"`

        - `"maintenance"`

        - `"media_erasure"`

        - `"verify"`

  - `BetaGoogleManagedStorageRegionActive object`

    The configured bucket passed verification, and the region applies it.

    - `type: "active"`

    - `effective_bucket: BetaGoogleManagedBucketReference or null`

      The bucket that the region applies now. While a replacement bucket is `pending` or `failed`, this is the previous bucket. `null` when the region applies no bucket.

    - `failed_checks: array of BetaGoogleManagedStorageFailedCheck`

      The checks that failed in the latest reported daily verification. Empty when that verification passed.

      - `check: "label_mismatch" or "location_mismatch" or "encryption" or 8 more`

        Which check failed, such as `label_mismatch` or `grant_mismatch`. Anthropic may add values.

      - `message: string`

        What failed and, where the end customer can fix it, what to change.

      - `role: "ingest" or "read" or "maintenance" or 2 more or null`

        For a check about one of the accounts that Anthropic uses to reach the bucket, the kind of access that account has, such as `ingest`. `null` for any other check. Anthropic may add values.

    - `validated_at: string`

      When the status last became `active`, in RFC 3339 format.

      format: date-time

  - `BetaGoogleManagedStorageRegionFailed object`

    The region stopped retrying verification before the configured bucket passed. To restart verification, send the region a bucket again, either the same bucket or a different one.

    - `type: "failed"`

    - `effective_bucket: BetaGoogleManagedBucketReference or null`

      The bucket that the region applies now. While a replacement bucket is `pending` or `failed`, this is the previous bucket. `null` when the region applies no bucket.

    - `failed_checks: array of BetaGoogleManagedStorageFailedCheck`

      The checks that failed in the last reported verification attempt.

      - `check: "label_mismatch" or "location_mismatch" or "encryption" or 8 more`

        Which check failed, such as `label_mismatch` or `grant_mismatch`. Anthropic may add values.

      - `message: string`

        What failed and, where the end customer can fix it, what to change.

      - `role: "ingest" or "read" or "maintenance" or 2 more or null`

        For a check about one of the accounts that Anthropic uses to reach the bucket, the kind of access that account has, such as `ingest`. `null` for any other check. Anthropic may add values.

  - `BetaGoogleManagedStorageRegionSuspended object`

    Anthropic has withdrawn or paused its approval of customer-owned storage for this profile, so the region does not apply the control.

    - `type: "suspended"`

    - `effective_bucket: BetaGoogleManagedBucketReference or null`

      The bucket that the region applies now. While a replacement bucket is `pending` or `failed`, this is the previous bucket. `null` when the region applies no bucket.
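
The five variants carry different fields, so a client would typically branch on `type` before reading `failed_checks` or `validated_at`. Below is a minimal sketch, assuming a status object already decoded from JSON. The helper `summarize_region`, its summary wording, the sample values, and the fallback for an unknown `type` are illustrative choices, not part of the API.

```python
def summarize_region(status: dict) -> str:
    """Hypothetical helper: summarize one region's storage status."""
    kind = status["type"]
    if kind == "not_configured":
        return "no bucket set"
    if kind == "pending":
        count = len(status["failed_checks"])
        return f"verifying, {count} failed check(s) in the latest attempt"
    if kind == "active":
        summary = f"active since {status['validated_at']}"
        # On an active region, failed checks come from daily verification.
        if status["failed_checks"]:
            summary += ", latest daily verification failed"
        return summary
    if kind == "failed":
        return "verification stopped, send a bucket again to restart"
    if kind == "suspended":
        return "approval withdrawn or paused, control not applied"
    # Defensive fallback (an assumption): report a type this sketch lacks.
    return f"unknown status type: {kind}"


# Hypothetical sample data; every value is a placeholder.
active = {
    "type": "active",
    "effective_bucket": {
        "bucket_name": "example-bucket",
        "project_number": "123456789012",
    },
    "failed_checks": [
        {"check": "versioning", "role": None, "message": "example"},
    ],
    "validated_at": "2026-09-01T12:00:00Z",
}

print(summarize_region(active))
```

The `active` branch inspects `failed_checks` as well as `type`, because that variant also reports any checks that failed in the latest daily verification.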

### Beta Google Managed Storage Region Suspended

- `BetaGoogleManagedStorageRegionSuspended object`

  Anthropic has withdrawn or paused its approval of customer-owned storage for this profile, so the region does not apply the control.

  - `type: "suspended"`

  - `effective_bucket: BetaGoogleManagedBucketReference or null`

    The bucket that the region applies now. While a replacement bucket is `pending` or `failed`, this is the previous bucket. `null` when the region applies no bucket.

    - `bucket_name: string`

      The bucket's Cloud Storage name.

    - `project_number: string`

      The number of the Google Cloud project that holds the bucket, in decimal.
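
To check whether a region applies a particular bucket, a client has to account for a `null` `effective_bucket`. This minimal sketch assumes a status object already decoded from JSON. The helper `applies_bucket` and the bucket names and project number are hypothetical.

```python
def applies_bucket(status: dict, bucket_name: str, project_number: str) -> bool:
    """Hypothetical helper: does the region apply this bucket right now?"""
    bucket = status["effective_bucket"]
    # `null` in JSON decodes to None: the region applies no bucket.
    if bucket is None:
        return False
    # `project_number` is a decimal string, so compare it as a string.
    return (
        bucket["bucket_name"] == bucket_name
        and bucket["project_number"] == project_number
    )


# Hypothetical sample data; names and numbers are placeholders.
old_bucket = {"bucket_name": "old-bucket", "project_number": "123456789012"}
suspended = {"type": "suspended", "effective_bucket": None}
replacing = {
    "type": "pending",
    "effective_bucket": old_bucket,
    "failed_checks": [],
}

print(applies_bucket(suspended, "old-bucket", "123456789012"))  # False
# While a replacement is pending, the previous bucket is still effective.
print(applies_bucket(replacing, "old-bucket", "123456789012"))  # True
print(applies_bucket(replacing, "new-bucket", "123456789012"))  # False
```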