---
title: Data Controls
url: https://platform.claude.com/docs/en/api/beta/organization/providers/google/projects/data_controls
---

# Data Controls

## Get Google-Managed Project Data Controls

**GET** `/v1/organizations/providers/google/projects/{project_number}/data_controls`

Get a Google Cloud project's encryption keys and storage buckets for Claude on Google Cloud's Agent Platform, with each region's status.

Your organization must have proved that it owns the project.

### Path parameters

- `project_number: string`

  The Google Cloud project's number, such as `123456789012`, not its project ID.
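
Because the path takes the project number and not the project ID, a script may need to convert one to the other. The following is a minimal sketch. It assumes the `gcloud` CLI is installed and signed in with access to the project. The helper name `resolve_project_number` is hypothetical.

```bash
# Hypothetical helper: print a project number, given a number or a project ID.
resolve_project_number() {
  case "$1" in
    '')
      echo 'usage: resolve_project_number PROJECT_NUMBER_OR_ID' >&2
      return 1
      ;;
    *[!0-9]*)
      # Contains a non-digit, so treat it as a project ID and look it up.
      # Assumption: gcloud is installed and can read this project.
      gcloud projects describe "$1" --format='value(projectNumber)'
      ;;
    *)
      # Only digits: already a project number.
      printf '%s\n' "$1"
      ;;
  esac
}

PROJECT_NUMBER="$(resolve_project_number 123456789012)"
echo "$PROJECT_NUMBER"  # 123456789012
```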

### Headers

- `"anthropic-version": optional string`

  The version of the Claude API you want to use.

  Read more about [versioning and our version history](https://platform.claude.com/docs/en/api/versioning?sdk=http).

- `"anthropic-beta": array of AnthropicBeta`

  This endpoint is in beta: requests must send `google-managed-data-controls-2026-09-01` in this header.

  - `string`

  - `"computer-use-2024-10-22"`

  - `"computer-use-2025-01-24"`

  - `"output-128k-2025-02-19"`

  - `"mcp-client-2025-04-04"`

  - `"mcp-client-2025-11-20"`

  - `"dev-full-thinking-2025-05-14"`

  - `"interleaved-thinking-2025-05-14"`

  - `"code-execution-2025-05-22"`

  - `"context-1m-2025-08-07"`

  - `"context-management-2025-06-27"`

  - `"model-context-window-exceeded-2025-08-26"`

  - `"fast-mode-2026-02-01"`

  - `"output-300k-2026-03-24"`

  - `"user-profiles-2026-03-24"`

  - `"user-profiles-2026-08-18"`

  - `"user-profiles-2026-09-04"`

  - `"advisor-tool-2026-03-01"`

  - `"managed-agents-2026-04-01"`

  - `"dreaming-2026-04-21"`

  - `"thinking-token-count-2026-05-13"`

  - `"server-side-fallback-2026-06-01"`

  - `"server-side-fallback-2026-07-01"`

  - `"fallback-credit-2026-06-01"`

  - `"fallback-credit-2026-07-01"`

  - `"agent-memory-2026-07-22"`

  - `"mid-conversation-tool-changes-2026-07-01"`

  - `"compact-2026-01-12"`

  - `"computer-use-2025-11-24"`

  - `"mcp-tunnels-2026-06-22"`

  - `"structured-outputs-2025-11-13"`

  - `"task-budgets-2026-03-13"`

  - `"thinking-display-updates-2026-08-18"`

  - `"mid-conversation-output-config-2026-07-01"`

  - `"thinking-binding-controls-2026-08-01"`

  - `"mid-conversation-system-clear-at-2026-08-21"`

  - `"compact-2026-09-04"`

  - `"inline-tools-2026-09-15"`

  - `"mcp-client-2026-09-15"`

  - `"ce-plugins-2026-09-01"`

  - `"spend-limit-reads-2026-09-26"`

  - `"telemetry-destinations-2026-08-11"`

  - `"webhooks-2026-10-07"`

  - `"admin-user-sign-out-2026-10-08"`

  - `"message-threads-2026-08-12"`

  - `"analytics-usage-cost-2026-08-24"`

  - `"experimental-claude-tag-2026-10-21"`

  - `"admin-ip-allowlist-2026-10-22"`

  - `"ce-claude-code-managed-settings-2026-10-06"`

  - `"ce-connectors-2026-09-16"`

  - `"ce-project-tags-2026-10-09"`

  - `"efs-2026-10-01"`

  - `"google-managed-data-controls-2026-09-01"`

  - `"mcp-client-2026-11-21"`

  - `"platform-efs-attestation-2026-11-05"`

  - `"resumption-2026-10-08"`

  - `"thinking-display-titles-2026-12-01"`

  - `"user-profiles-billing-2026-10-01"`

### Returns

- `BetaGoogleManagedProjectDataControls object`

  A Google Cloud project's encryption key and storage bucket settings for Claude on Google Cloud's Agent Platform. Your organization has one of these objects for each Google Cloud project that it has proved it owns. You can read and update it, but not create or delete it.

  Keys and buckets are set for each region. A request's region depends on the Google endpoint it is sent to. `us` is the US multi-region endpoint and the regional endpoint of every location whose name starts with `us-`. `eu` is the EU multi-region endpoint and the regional endpoint of every location whose name starts with `europe-`. `sg` is the `asia-southeast1` regional endpoint. `global` is the global endpoint, wherever Google serves the request. Anthropic may add regions.

  - `type: "google_managed_project_data_controls"`

    Object type. Always `google_managed_project_data_controls`.

    default: google_managed_project_data_controls

  - `cmek: BetaGoogleManagedProjectCMEKControl`

    The customer-managed encryption key control: the key in your Google Cloud KMS that is set for each region. It covers the project's requests that name no user profile, and requests that name a user profile with no key of its own for the project.

    - `BetaGoogleManagedProjectCMEKDisabled object`

      The control is off and has no keys.

      - `type: "disabled"`

        default: disabled

      - `retired_keys: array of BetaGoogleManagedProjectRetiredKey`

        Keys that a region has retired, earliest `expires_at` first.

        - `expires_at: string`

          When this entry is removed, in RFC 3339 format.

          format: date-time

        - `external_key_id: string`

          The ID of the retired External Key (`ekey_...`).

        - `region: string`

          The code of the region that retired the key.

    - `BetaGoogleManagedProjectCMEKEnabled object`

      The control is on and has a key for at least one region.

      - `type: "enabled"`

        default: enabled

      - `external_key_ids: map[string]`

        The ID of the External Key configured for each region (`ekey_...`), keyed by region code. A region with no key is left out.

      - `retired_keys: array of BetaGoogleManagedProjectRetiredKey`

        Keys that a region has retired, earliest `expires_at` first.

        - `expires_at: string`

          When this entry is removed, in RFC 3339 format.

          format: date-time

        - `external_key_id: string`

          The ID of the retired External Key (`ekey_...`).

        - `region: string`

          The code of the region that retired the key.

      - `status: map[BetaGoogleManagedProjectCMEKRegionStatus]`

        Each region's status for the control, keyed by region code. A region that is not offered to your organization may have no entry, and Anthropic may add regions.

        - `BetaGoogleManagedProjectCMEKRegionNotConfigured object`

          No key is set for this region.

          - `type: "not_configured"`

            default: not_configured

          - `effective_external_key_id: string or null`

            The ID of the External Key that the region applies now (`ekey_...`). While a replacement key is `pending` or `failed`, this is the previous key. `null` when the region applies no key.

        - `BetaGoogleManagedProjectCMEKRegionPending object`

          The region is validating the configured key, or the key has passed validation and the region has not yet started to apply it.

          - `type: "pending"`

            default: pending

          - `effective_external_key_id: string or null`

            The ID of the External Key that the region applies now (`ekey_...`). While a replacement key is `pending` or `failed`, this is the previous key. `null` when the region applies no key.

          - `error: string or null`

            Why the latest validation attempt failed. `null` when no attempt has failed.

        - `BetaGoogleManagedProjectCMEKRegionActive object`

          The configured key passed validation, and the region applies it.

          - `type: "active"`

            default: active

          - `effective_external_key_id: string or null`

            The ID of the External Key that the region applies now (`ekey_...`). While a replacement key is `pending` or `failed`, this is the previous key. `null` when the region applies no key.

          - `error: string or null`

            Why Google Cloud KMS refused the region's latest use of the key. `null` when the region has no refusal to report. A `null` does not mean that the key works.

          - `last_checked_at: string or null`

            When the region last received a successful response from Google Cloud KMS for the key, in RFC 3339 format. `null` when it has none to report.

            format: date-time

          - `validated_at: string`

            When the status last became `active`, in RFC 3339 format.

            format: date-time

        - `BetaGoogleManagedProjectCMEKRegionFailed object`

          The region stopped retrying validation before the configured key passed. To restart validation, send the region a key again. It can be the same key.

          - `type: "failed"`

            default: failed

          - `effective_external_key_id: string or null`

            The ID of the External Key that the region applies now (`ekey_...`). While a replacement key is `pending` or `failed`, this is the previous key. `null` when the region applies no key.

          - `error: string`

            Why the region cannot use the configured key.

        - `BetaGoogleManagedProjectCMEKRegionSuspended object`

          Anthropic has withdrawn or paused its approval of customer-managed keys for this project, so the region does not apply the control.

          - `type: "suspended"`

            default: suspended

          - `effective_external_key_id: string or null`

            The ID of the External Key that the region applies now (`ekey_...`). While a replacement key is `pending` or `failed`, this is the previous key. `null` when the region applies no key.

  - `project_number: string`

    The number of the Google Cloud project that these controls belong to, in decimal.

  - `storage: BetaGoogleManagedProjectStorageControl`

    The customer-owned storage control: the Cloud Storage bucket of yours that is set for each region. It covers the project's requests that name no user profile, and requests that name a user profile with no bucket of its own for the project.

    - `BetaGoogleManagedProjectStorageDisabled object`

      The control is off and has no buckets.

      - `type: "disabled"`

        default: disabled

      - `retired_buckets: array of BetaGoogleManagedProjectRetiredBucket`

        Buckets that a region has retired, earliest `expires_at` first.

        - `bucket_name: string`

          The bucket's Cloud Storage name.

        - `expires_at: string`

          When this entry is removed, in RFC 3339 format.

          format: date-time

        - `project_number: string`

          The number of the Google Cloud project that holds the bucket, in decimal.

        - `region: string`

          The code of the region that retired the bucket.

    - `BetaGoogleManagedProjectStorageEnabled object`

      The control is on and has a bucket for at least one region.

      - `type: "enabled"`

        default: enabled

      - `buckets: map[BetaGoogleManagedProjectStorageBucket]`

        The bucket configured for each region, keyed by region code. A region with no bucket is left out.

        - `bucket_name: string`

          The bucket's Cloud Storage name.

        - `kms_key_name: string or null`

          The resource name of the Cloud KMS key that the bucket uses by default to encrypt objects. `null` until the region has confirmed the bucket, or when the bucket has no default key.

        - `location: string or null`

          The bucket's location, as Cloud Storage reports it. `null` until the region has confirmed the bucket.

        - `project_id: string or null`

          The ID of the project that holds the bucket. `null` until the region has confirmed the bucket.

        - `project_number: string`

          The number of the Google Cloud project that holds the bucket, in decimal.

      - `retired_buckets: array of BetaGoogleManagedProjectRetiredBucket`

        Buckets that a region has retired, earliest `expires_at` first.

        - `bucket_name: string`

          The bucket's Cloud Storage name.

        - `expires_at: string`

          When this entry is removed, in RFC 3339 format.

          format: date-time

        - `project_number: string`

          The number of the Google Cloud project that holds the bucket, in decimal.

        - `region: string`

          The code of the region that retired the bucket.

      - `status: map[BetaGoogleManagedProjectStorageRegionStatus]`

        Each region's status for the control, keyed by region code. A region that is not offered to your organization may have no entry, and Anthropic may add regions.

        - `BetaGoogleManagedProjectStorageRegionNotConfigured object`

          No bucket is set for this region.

          - `type: "not_configured"`

            default: not_configured

          - `effective_bucket: BetaGoogleManagedProjectEffectiveBucket or null`

            The bucket that the region applies now. While a replacement bucket is `pending` or `failed`, this is the previous bucket. `null` when the region applies no bucket.

            - `bucket_name: string`

              The bucket's Cloud Storage name.

            - `project_number: string`

              The number of the Google Cloud project that holds the bucket, in decimal.

        - `BetaGoogleManagedProjectStorageRegionPending object`

          The region is verifying the configured bucket.

          - `type: "pending"`

            default: pending

          - `effective_bucket: BetaGoogleManagedProjectEffectiveBucket or null`

            The bucket that the region applies now. While a replacement bucket is `pending` or `failed`, this is the previous bucket. `null` when the region applies no bucket.

          - `failed_checks: array of BetaGoogleManagedProjectStorageFailedCheck`

            The checks that the latest reported verification attempt failed. Empty when none has failed.

            - `check: "bucket_settings" or "deletion_policy" or "encryption" or 8 more`

              Which check failed, such as `label_mismatch` or `grant_mismatch`. Anthropic may add values.

              - `"bucket_settings"`

              - `"deletion_policy"`

              - `"encryption"`

              - `"grant_mismatch"`

              - `"kms_key_refused"`

              - `"label_mismatch"`

              - `"lifecycle_rules"`

              - `"location_mismatch"`

              - `"probe_failed"`

              - `"project_not_verified"`

              - `"versioning"`

            - `message: string`

              What failed and, where you can fix it, what to change.

            - `role: "ingest" or "maintenance" or "media_erasure" or 2 more or null`

              For a check that concerns one of the accounts Anthropic uses to reach the bucket, the kind of access that account has, such as `ingest`. `null` for any other check. Anthropic may add values.

              - `"ingest"`

              - `"maintenance"`

              - `"media_erasure"`

              - `"read"`

              - `"verify"`

        - `BetaGoogleManagedProjectStorageRegionActive object`

          The configured bucket passed verification, and the region applies it.

          - `type: "active"`

            default: active

          - `effective_bucket: BetaGoogleManagedProjectEffectiveBucket or null`

            The bucket that the region applies now. While a replacement bucket is `pending` or `failed`, this is the previous bucket. `null` when the region applies no bucket.

          - `failed_checks: array of BetaGoogleManagedProjectStorageFailedCheck`

            The checks that the latest reported daily verification failed. Empty when it passed.

            - `check: "bucket_settings" or "deletion_policy" or "encryption" or 8 more`

              Which check failed, such as `label_mismatch` or `grant_mismatch`. Anthropic may add values.

            - `message: string`

              What failed and, where you can fix it, what to change.

            - `role: "ingest" or "maintenance" or "media_erasure" or 2 more or null`

              For a check that concerns one of the accounts Anthropic uses to reach the bucket, the kind of access that account has, such as `ingest`. `null` for any other check. Anthropic may add values.

          - `validated_at: string`

            When the status last became `active`, in RFC 3339 format.

            format: date-time

        - `BetaGoogleManagedProjectStorageRegionFailed object`

          The region stopped retrying verification before the configured bucket passed. To restart verification, send the region a bucket again. It can be the same bucket.

          - `type: "failed"`

            default: failed

          - `effective_bucket: BetaGoogleManagedProjectEffectiveBucket or null`

            The bucket that the region applies now. While a replacement bucket is `pending` or `failed`, this is the previous bucket. `null` when the region applies no bucket.

          - `failed_checks: array of BetaGoogleManagedProjectStorageFailedCheck`

            The checks that the last reported verification attempt failed.

            - `check: "bucket_settings" or "deletion_policy" or "encryption" or 8 more`

              Which check failed, such as `label_mismatch` or `grant_mismatch`. Anthropic may add values.

            - `message: string`

              What failed and, where you can fix it, what to change.

            - `role: "ingest" or "maintenance" or "media_erasure" or 2 more or null`

              For a check that concerns one of the accounts Anthropic uses to reach the bucket, the kind of access that account has, such as `ingest`. `null` for any other check. Anthropic may add values.

        - `BetaGoogleManagedProjectStorageRegionSuspended object`

          Anthropic has withdrawn or paused its approval of customer-owned storage for this project, so the region does not apply the control.

          - `type: "suspended"`

            default: suspended

          - `effective_bucket: BetaGoogleManagedProjectEffectiveBucket or null`

            The bucket that the region applies now. While a replacement bucket is `pending` or `failed`, this is the previous bucket. `null` when the region applies no bucket.

  - `updated_at: string`

    When an update last changed a control, or a region's status last changed, in RFC 3339 format. This value does not change when a region's status changes to or from `suspended`, when only `last_checked_at` changes, or when a retired entry is removed.

    format: date-time
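
The rules that map a Google endpoint to a region code can be sketched as a lookup. The helper name `region_for_location` is hypothetical, and it assumes that your script refers to the US multi-region, EU multi-region, and global endpoints as `us`, `eu`, and `global`.

```bash
# Hypothetical helper: print the region code for a Google endpoint location.
region_for_location() {
  case "$1" in
    # Assumption: the multi-region and global endpoints are passed in
    # as "us", "eu", and "global".
    global)          echo global ;;
    us | us-*)       echo us ;;
    eu | europe-*)   echo eu ;;
    asia-southeast1) echo sg ;;
    *)
      # Anthropic may add regions, so fail instead of guessing.
      echo "no known region code for location: $1" >&2
      return 1
      ;;
  esac
}

region_for_location us-east5         # us
region_for_location europe-west1     # eu
region_for_location asia-southeast1  # sg
```

Only `asia-southeast1` maps to `sg`. Other `asia-` locations match no listed region and reach the error branch.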
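
The `cmek` and `storage` controls use the same five region status types, so one branch can handle both. This sketch turns a status `type` into a short operator hint. The helper name `describe_region_status` and the wording of the hints are illustrative, not part of the API.

```bash
# Hypothetical helper: print a hint for a region status type, and succeed
# only when the region applies the configured key or bucket.
describe_region_status() {
  case "$1" in
    active)
      # Still read error (cmek) or failed_checks (storage): an active
      # region can report later problems there.
      echo 'applied'
      return 0
      ;;
    pending)        echo 'still being checked; read the status again later' ;;
    failed)         echo 'retries stopped; fix the cause and send it again' ;;
    suspended)      echo 'approval withdrawn or paused; control not applied' ;;
    not_configured) echo 'nothing set for this region' ;;
    # Assumption: an unrecognized type is safest treated as not applied.
    *)              echo "unknown status: $1" ;;
  esac
  return 1
}

describe_region_status active  # applied
```

While a replacement is `pending` or `failed`, the region can still apply the previous key or bucket. Read `effective_external_key_id` or `effective_bucket` to see what is in use now.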

### Example

```bash
curl "https://api.anthropic.com/v1/organizations/providers/google/projects/$PROJECT_NUMBER/data_controls" \
    -H 'anthropic-version: 2026-10-21' \
    -H 'anthropic-beta: google-managed-data-controls-2026-09-01' \
    -H "Authorization: Bearer $ANTHROPIC_API_KEY"
```

#### Response (200)

```json
{
  "cmek": {
    "retired_keys": [
      {
        "expires_at": "2019-12-27T18:11:19.117Z",
        "external_key_id": "ekey_01SDCCSbTxrXDpWc1phhtcfK",
        "region": "us"
      }
    ],
    "type": "disabled"
  },
  "project_number": "123456789012",
  "storage": {
    "retired_buckets": [
      {
        "bucket_name": "bucket_name",
        "expires_at": "2019-12-27T18:11:19.117Z",
        "project_number": "project_number",
        "region": "us"
      }
    ],
    "type": "disabled"
  },
  "type": "google_managed_project_data_controls",
  "updated_at": "2019-12-27T18:11:19.117Z"
}
```
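
The shape of `cmek` and `storage` depends on `type`: only an `enabled` control has a `status` map. The following sketch reads a response on standard input and handles both shapes. It assumes `jq` is installed. The helper names `summarize_controls` and `list_problems` are hypothetical.

```bash
# Hypothetical helper: one line per disabled control, or one line per region
# with its status and the key or bucket it applies now. Assumes jq.
summarize_controls() {
  jq -r '
    ("cmek", "storage") as $name
    | .[$name] as $control
    | if $control.type == "disabled" then "\($name) disabled"
      else
        $control.status | to_entries[]
        | (.value.effective_external_key_id
           // .value.effective_bucket.bucket_name
           // "none") as $effective
        | "\($name) \(.key) \(.value.type) \($effective)"
      end'
}

# Hypothetical helper: print key errors and failed bucket checks. Assumes jq.
list_problems() {
  jq -r '
    (.cmek.status // {} | to_entries[]
      | select(.value.error != null)
      | "cmek \(.key): \(.value.error)"),
    (.storage.status // {} | to_entries[]
      | .key as $region
      | (.value.failed_checks // [])[]
      | "storage \($region): \(.check): \(.message)")'
}
```

Pipe the output of the `curl` request into either function. For the response shown here, `summarize_controls` prints `cmek disabled` and `storage disabled`, and `list_problems` prints nothing.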

## Update Google-Managed Project Data Controls

**POST** `/v1/organizations/providers/google/projects/{project_number}/data_controls`

Turn a control on or off, or change the key or bucket set for a region. Controls and regions that you leave out stay as they are.

Your organization must have proved that it owns the project. Only one organization at a time can have controls turned on for a project.

**Requires a credential that identifies a user or a service account**: an OAuth access token with the `org:admin` scope, or an organization-scoped API key that belongs to a user or service account whose organization role can update these controls. The `admin`, `owner`, and `primary_owner` roles can update them. A request made with an Admin API key gets a `403` error.
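
An Admin API key shows up as a `403`, so it helps to check the status code on its own. This is a minimal sketch. The helper name `update_data_controls` is hypothetical. It reuses the headers from the GET example and assumes that `ANTHROPIC_API_KEY` holds a credential this endpoint accepts and that the body is sent as `application/json`.

```bash
# Hypothetical helper: update_data_controls PROJECT_NUMBER JSON_BODY
# Prints the response body and fails on any non-2xx status.
update_data_controls() {
  response_file="$(mktemp)"
  # -d makes curl send a POST; -w prints only the HTTP status code to stdout.
  # Assumption: the body is JSON and the auth header matches the GET example.
  http_code="$(curl -sS -o "$response_file" -w '%{http_code}' \
    "https://api.anthropic.com/v1/organizations/providers/google/projects/$1/data_controls" \
    -H 'Content-Type: application/json' \
    -H 'anthropic-version: 2026-10-21' \
    -H 'anthropic-beta: google-managed-data-controls-2026-09-01' \
    -H "Authorization: Bearer $ANTHROPIC_API_KEY" \
    -d "$2")"
  cat "$response_file"
  rm -f "$response_file"
  case "$http_code" in
    2??) return 0 ;;
    403) echo 'HTTP 403: check the credential type and its role' >&2 ;;
    *)   echo "HTTP $http_code" >&2 ;;
  esac
  return 1
}
```

For example, `update_data_controls "$PROJECT_NUMBER" '{"cmek":{"type":"disabled"}}'` turns the key control off and leaves the storage control as it is.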

### Path parameters

- `project_number: string`

  The Google Cloud project's number, such as `123456789012`, not its project ID.

### Headers

- `"anthropic-version": optional string`

  The version of the Claude API you want to use.

  Read more about [versioning and our version history](https://platform.claude.com/docs/en/api/versioning?sdk=http).

- `"anthropic-beta": array of AnthropicBeta`

  This endpoint is in beta: requests must send `google-managed-data-controls-2026-09-01` in this header.

  - `string`

  - `"computer-use-2024-10-22"`

  - `"computer-use-2025-01-24"`

  - `"output-128k-2025-02-19"`

  - `"mcp-client-2025-04-04"`

  - `"mcp-client-2025-11-20"`

  - `"dev-full-thinking-2025-05-14"`

  - `"interleaved-thinking-2025-05-14"`

  - `"code-execution-2025-05-22"`

  - `"context-1m-2025-08-07"`

  - `"context-management-2025-06-27"`

  - `"model-context-window-exceeded-2025-08-26"`

  - `"fast-mode-2026-02-01"`

  - `"output-300k-2026-03-24"`

  - `"user-profiles-2026-03-24"`

  - `"user-profiles-2026-08-18"`

  - `"user-profiles-2026-09-04"`

  - `"advisor-tool-2026-03-01"`

  - `"managed-agents-2026-04-01"`

  - `"dreaming-2026-04-21"`

  - `"thinking-token-count-2026-05-13"`

  - `"server-side-fallback-2026-06-01"`

  - `"server-side-fallback-2026-07-01"`

  - `"fallback-credit-2026-06-01"`

  - `"fallback-credit-2026-07-01"`

  - `"agent-memory-2026-07-22"`

  - `"mid-conversation-tool-changes-2026-07-01"`

  - `"compact-2026-01-12"`

  - `"computer-use-2025-11-24"`

  - `"mcp-tunnels-2026-06-22"`

  - `"structured-outputs-2025-11-13"`

  - `"task-budgets-2026-03-13"`

  - `"thinking-display-updates-2026-08-18"`

  - `"mid-conversation-output-config-2026-07-01"`

  - `"thinking-binding-controls-2026-08-01"`

  - `"mid-conversation-system-clear-at-2026-08-21"`

  - `"compact-2026-09-04"`

  - `"inline-tools-2026-09-15"`

  - `"mcp-client-2026-09-15"`

  - `"ce-plugins-2026-09-01"`

  - `"spend-limit-reads-2026-09-26"`

  - `"telemetry-destinations-2026-08-11"`

  - `"webhooks-2026-10-07"`

  - `"admin-user-sign-out-2026-10-08"`

  - `"message-threads-2026-08-12"`

  - `"analytics-usage-cost-2026-08-24"`

  - `"experimental-claude-tag-2026-10-21"`

  - `"admin-ip-allowlist-2026-10-22"`

  - `"ce-claude-code-managed-settings-2026-10-06"`

  - `"ce-connectors-2026-09-16"`

  - `"ce-project-tags-2026-10-09"`

  - `"efs-2026-10-01"`

  - `"google-managed-data-controls-2026-09-01"`

  - `"mcp-client-2026-11-21"`

  - `"platform-efs-attestation-2026-11-05"`

  - `"resumption-2026-10-08"`

  - `"thinking-display-titles-2026-12-01"`

  - `"user-profiles-billing-2026-10-01"`

### Body parameters

- `cmek: optional BetaGoogleManagedProjectCMEKControlParams`

  The customer-managed encryption key control. Leave it out to keep the control as it is. Send `cmek`, `storage`, or both.

  - `BetaGoogleManagedProjectCMEKDisabledParams object`

    Turns the control off and removes every region's key.

    - `type: "disabled"`

  - `BetaGoogleManagedProjectCMEKEnabledParams object`

    Turns the control on, or changes its keys while it is on.

    - `type: "enabled"`

    - `external_key_ids: optional map[string]`

      The External Key to use in each region, keyed by region code, such as `us` or `eu`. An External Key ID (`ekey_...`) sets that region's key, `null` removes it, and a region you leave out keeps its key. While the control is on, at least one region must have a key.

- `storage: optional BetaGoogleManagedProjectStorageControlParams`

  The customer-owned storage control. Leave it out to keep the control as it is. Send `cmek`, `storage`, or both.

  - `BetaGoogleManagedProjectStorageDisabledParams object`

    Turns the control off and removes every region's bucket.

    - `type: "disabled"`

  - `BetaGoogleManagedProjectStorageEnabledParams object`

    Turns the control on, or changes its buckets while it is on.

    - `type: "enabled"`

    - `buckets: optional map[BetaGoogleManagedProjectBucketReference]`

      The bucket to use in each region, keyed by region code, such as `us` or `eu`. An object with `project_number` and `bucket_name` sets that region's bucket, `null` removes it, and a region you leave out keeps its bucket. A bucket can serve only one region. While the control is on, at least one region must have a bucket.

      - `bucket_name: string`

        The bucket's Cloud Storage name.

      - `project_number: string`

        The number of the Google Cloud project that holds the bucket, in decimal.
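
The parameters above combine into a few common request bodies: set one region, remove one region, or turn a control off. This sketch builds each one. The helper names and the bucket name `example-eu-bucket` are hypothetical, and the helpers assume their arguments need no JSON escaping.

```bash
# Hypothetical helpers. Assumption: arguments contain no quotes or
# backslashes, because printf does not escape JSON.

# Set one region's key. Other regions and the storage control stay as they are.
set_key_body() {  # REGION EXTERNAL_KEY_ID
  printf '{"cmek":{"type":"enabled","external_key_ids":{"%s":"%s"}}}\n' "$1" "$2"
}

# Remove one region's key with null. Another region must still have a key.
remove_key_body() {  # REGION
  printf '{"cmek":{"type":"enabled","external_key_ids":{"%s":null}}}\n' "$1"
}

# Set one region's bucket. A bucket can serve only one region.
set_bucket_body() {  # REGION BUCKET_PROJECT_NUMBER BUCKET_NAME
  printf '{"storage":{"type":"enabled","buckets":{"%s":{"project_number":"%s","bucket_name":"%s"}}}}\n' \
    "$1" "$2" "$3"
}

# Turn a control off, which removes every region's key or bucket.
disable_body() {  # cmek or storage
  printf '{"%s":{"type":"disabled"}}\n' "$1"
}

set_key_body us ekey_01SDCCSbTxrXDpWc1phhtcfK
set_bucket_body eu 123456789012 example-eu-bucket  # hypothetical bucket name
disable_body storage  # {"storage":{"type":"disabled"}}
```

Send the output as the POST body, for example with `curl -d "$(remove_key_body eu)"`. To remove the last remaining key or bucket, turn the control off instead, because an enabled control needs at least one region set.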

### Returns

- `BetaGoogleManagedProjectDataControls object`

  A Google Cloud project's encryption key and storage bucket settings for Claude on Google Cloud's Agent Platform. Your organization has one of these objects for each Google Cloud project that it has proved it owns. You can read and update it, but not create or delete it.

  Keys and buckets are set for each region. A request's region depends on the Google endpoint it is sent to. `us` is the US multi-region endpoint and the regional endpoint of every location whose name starts with `us-`. `eu` is the EU multi-region endpoint and the regional endpoint of every location whose name starts with `europe-`. `sg` is the `asia-southeast1` regional endpoint. `global` is the global endpoint, wherever Google serves the request. Anthropic may add regions.

  - `type: "google_managed_project_data_controls"`

    Object type. Always `google_managed_project_data_controls`.

    default: google_managed_project_data_controls

  - `cmek: BetaGoogleManagedProjectCMEKControl`

    The customer-managed encryption key control: the key in your Google Cloud KMS that is set for each region. It covers the project's requests that name no user profile, and requests that name a user profile with no key of its own for the project.

    - `BetaGoogleManagedProjectCMEKDisabled object`

      The control is off and has no keys.

      - `type: "disabled"`

        default: disabled

      - `retired_keys: array of BetaGoogleManagedProjectRetiredKey`

        Keys that a region has retired, earliest `expires_at` first.

        - `expires_at: string`

          When this entry is removed, in RFC 3339 format.

          format: date-time

        - `external_key_id: string`

          The ID of the retired External Key (`ekey_...`).

        - `region: string`

          The code of the region that retired the key.

    - `BetaGoogleManagedProjectCMEKEnabled object`

      The control is on and has a key for at least one region.

      - `type: "enabled"`

        default: enabled

      - `external_key_ids: map[string]`

        The ID of the External Key configured for each region (`ekey_...`), keyed by region code. A region with no key is left out.

      - `retired_keys: array of BetaGoogleManagedProjectRetiredKey`

        Keys that a region has retired, earliest `expires_at` first.

        - `expires_at: string`

          When this entry is removed, in RFC 3339 format.

          format: date-time

        - `external_key_id: string`

          The ID of the retired External Key (`ekey_...`).

        - `region: string`

          The code of the region that retired the key.

      - `status: map[BetaGoogleManagedProjectCMEKRegionStatus]`

        Each region's status for the control, keyed by region code. A region that is not offered to your organization may have no entry, and Anthropic may add regions.

        - `BetaGoogleManagedProjectCMEKRegionNotConfigured object`

          No key is set for this region.

          - `type: "not_configured"`

            default: not_configured

          - `effective_external_key_id: string or null`

            The ID of the External Key that the region applies now (`ekey_...`). While a replacement key is `pending` or `failed`, this is the previous key. `null` when the region applies no key.

        - `BetaGoogleManagedProjectCMEKRegionPending object`

          The region is validating the configured key, or the key has passed validation and the region has not yet started to apply it.

          - `type: "pending"`

            default: pending

          - `effective_external_key_id: string or null`

            The ID of the External Key that the region applies now (`ekey_...`). While a replacement key is `pending` or `failed`, this is the previous key. `null` when the region applies no key.

          - `error: string or null`

            Why the latest validation attempt failed. `null` when no attempt has failed.

        - `BetaGoogleManagedProjectCMEKRegionActive object`

          The configured key passed validation, and the region applies it.

          - `type: "active"`

            default: active

          - `effective_external_key_id: string or null`

            The ID of the External Key that the region applies now (`ekey_...`). While a replacement key is `pending` or `failed`, this is the previous key. `null` when the region applies no key.

          - `error: string or null`

            Why Google Cloud KMS refused the region's latest use of the key. `null` when the region has no refusal to report. A `null` does not mean that the key works.

          - `last_checked_at: string or null`

            When the region last received a successful response from Google Cloud KMS for the key, in RFC 3339 format. `null` when it has none to report.

            format: date-time

          - `validated_at: string`

            When the status last became `active`, in RFC 3339 format.

            format: date-time

        - `BetaGoogleManagedProjectCMEKRegionFailed object`

          The region stopped retrying validation before the configured key passed. To restart validation, send the region a key again. It can be the same key.

          - `type: "failed"`

            default: failed

          - `effective_external_key_id: string or null`

            The ID of the External Key that the region applies now (`ekey_...`). While a replacement key is `pending` or `failed`, this is the previous key. `null` when the region applies no key.

          - `error: string`

            Why the region cannot use the configured key.

        - `BetaGoogleManagedProjectCMEKRegionSuspended object`

          Anthropic has withdrawn or paused its approval of customer-managed keys for this project, so the region does not apply the control.

          - `type: "suspended"`

            default: suspended

          - `effective_external_key_id: string or null`

            The ID of the External Key that the region applies now (`ekey_...`). While a replacement key is `pending` or `failed`, this is the previous key. `null` when the region applies no key.

  - `project_number: string`

    The number of the Google Cloud project that these controls belong to, in decimal.

  - `storage: BetaGoogleManagedProjectStorageControl`

    The customer-owned storage control: the Cloud Storage bucket of yours that is set for each region. It covers the project's requests that name no user profile, and requests that name a user profile with no bucket of its own for the project.

    - `BetaGoogleManagedProjectStorageDisabled object`

      The control is off and has no buckets.

      - `type: "disabled"`

        default: disabled

      - `retired_buckets: array of BetaGoogleManagedProjectRetiredBucket`

        Buckets that a region has retired, earliest `expires_at` first.

        - `bucket_name: string`

          The bucket's Cloud Storage name.

        - `expires_at: string`

          When this entry is removed, in RFC 3339 format.

          format: date-time

        - `project_number: string`

          The number of the Google Cloud project that holds the bucket, in decimal.

        - `region: string`

          The code of the region that retired the bucket.

    - `BetaGoogleManagedProjectStorageEnabled object`

      The control is on and has a bucket for at least one region.

      - `type: "enabled"`

        default: enabled

      - `buckets: map[BetaGoogleManagedProjectStorageBucket]`

        The bucket configured for each region, keyed by region code. A region with no bucket is left out.

        - `bucket_name: string`

          The bucket's Cloud Storage name.

        - `kms_key_name: string or null`

          The resource name of the Cloud KMS key that the bucket uses by default to encrypt objects. `null` until the region has confirmed the bucket, or when the bucket has no default key.

        - `location: string or null`

          The bucket's location, as Cloud Storage reports it. `null` until the region has confirmed the bucket.

        - `project_id: string or null`

          The ID of the project that holds the bucket. `null` until the region has confirmed the bucket.

        - `project_number: string`

          The number of the Google Cloud project that holds the bucket, in decimal.

      - `retired_buckets: array of BetaGoogleManagedProjectRetiredBucket`

        Buckets that a region has retired, earliest `expires_at` first.

        - `bucket_name: string`

          The bucket's Cloud Storage name.

        - `expires_at: string`

          When this entry is removed, in RFC 3339 format.

          format: date-time

        - `project_number: string`

          The number of the Google Cloud project that holds the bucket, in decimal.

        - `region: string`

          The code of the region that retired the bucket.

      - `status: map[BetaGoogleManagedProjectStorageRegionStatus]`

        Each region's status for the control, keyed by region code. A region that is not offered to your organization may have no entry. Anthropic may add regions.

        - `BetaGoogleManagedProjectStorageRegionNotConfigured object`

          No bucket is set for this region.

          - `type: "not_configured"`

            default: not_configured

          - `effective_bucket: BetaGoogleManagedProjectEffectiveBucket or null`

            The bucket that the region applies now. While a replacement bucket is `pending` or `failed`, this is the previous bucket. `null` when the region applies no bucket.

            - `bucket_name: string`

              The bucket's Cloud Storage name.

            - `project_number: string`

              The number of the Google Cloud project that holds the bucket, in decimal.

        - `BetaGoogleManagedProjectStorageRegionPending object`

          The region is verifying the configured bucket.

          - `type: "pending"`

            default: pending

          - `effective_bucket: BetaGoogleManagedProjectEffectiveBucket or null`

            The bucket that the region applies now. While a replacement bucket is `pending` or `failed`, this is the previous bucket. `null` when the region applies no bucket.

          - `failed_checks: array of BetaGoogleManagedProjectStorageFailedCheck`

            The checks that the latest reported verification attempt failed. Empty when none has failed.

            - `check: "bucket_settings" or "deletion_policy" or "encryption" or 8 more`

              Which check failed, such as `label_mismatch` or `grant_mismatch`. Anthropic may add values.

              - `"bucket_settings"`

              - `"deletion_policy"`

              - `"encryption"`

              - `"grant_mismatch"`

              - `"kms_key_refused"`

              - `"label_mismatch"`

              - `"lifecycle_rules"`

              - `"location_mismatch"`

              - `"probe_failed"`

              - `"project_not_verified"`

              - `"versioning"`

            - `message: string`

              What failed and, where you can fix it, what to change.

            - `role: "ingest" or "maintenance" or "media_erasure" or 2 more or null`

              For a check about one of the accounts that Anthropic uses to reach the bucket, the kind of access that account has, such as `ingest`. `null` for any other check. Anthropic may add values.

              - `"ingest"`

              - `"maintenance"`

              - `"media_erasure"`

              - `"read"`

              - `"verify"`

        - `BetaGoogleManagedProjectStorageRegionActive object`

          The configured bucket passed verification, and the region applies it.

          - `type: "active"`

            default: active

          - `effective_bucket: BetaGoogleManagedProjectEffectiveBucket or null`

            The bucket that the region applies now. While a replacement bucket is `pending` or `failed`, this is the previous bucket. `null` when the region applies no bucket.

          - `failed_checks: array of BetaGoogleManagedProjectStorageFailedCheck`

            The checks that the latest reported daily verification failed. Empty when it passed.

            - `check: "bucket_settings" or "deletion_policy" or "encryption" or 8 more`

              Which check failed, such as `label_mismatch` or `grant_mismatch`. Anthropic may add values.

            - `message: string`

              What failed and, where you can fix it, what to change.

            - `role: "ingest" or "maintenance" or "media_erasure" or 2 more or null`

              For a check about one of the accounts that Anthropic uses to reach the bucket, the kind of access that account has, such as `ingest`. `null` for any other check. Anthropic may add values.

          - `validated_at: string`

            When the status last became `active`, in RFC 3339 format.

            format: date-time

        - `BetaGoogleManagedProjectStorageRegionFailed object`

          The region stopped retrying verification before the configured bucket passed. To restart verification, send the region a bucket again. It can be the same bucket.

          - `type: "failed"`

            default: failed

          - `effective_bucket: BetaGoogleManagedProjectEffectiveBucket or null`

            The bucket that the region applies now. While a replacement bucket is `pending` or `failed`, this is the previous bucket. `null` when the region applies no bucket.

          - `failed_checks: array of BetaGoogleManagedProjectStorageFailedCheck`

            The checks that the last reported verification attempt failed.

            - `check: "bucket_settings" or "deletion_policy" or "encryption" or 8 more`

              Which check failed, such as `label_mismatch` or `grant_mismatch`. Anthropic may add values.

            - `message: string`

              What failed and, where you can fix it, what to change.

            - `role: "ingest" or "maintenance" or "media_erasure" or 2 more or null`

              For a check about one of the accounts that Anthropic uses to reach the bucket, the kind of access that account has, such as `ingest`. `null` for any other check. Anthropic may add values.

        - `BetaGoogleManagedProjectStorageRegionSuspended object`

          Anthropic has withdrawn or paused its approval of customer-owned storage for this project, so the region does not apply the control.

          - `type: "suspended"`

            default: suspended

          - `effective_bucket: BetaGoogleManagedProjectEffectiveBucket or null`

            The bucket that the region applies now. While a replacement bucket is `pending` or `failed`, this is the previous bucket. `null` when the region applies no bucket.

  - `updated_at: string`

    When an update last changed a control or a region's status last changed, in RFC 3339 format. This timestamp does not change when a region's status enters or leaves `suspended`, when only `last_checked_at` changes, or when a retired entry is removed.

    format: date-time
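
The storage statuses above call for different follow-ups, and an `active` region can still report failed daily checks. This is a minimal sketch of one way to pick a next step per region. The `storage_next_step` helper and its output labels are hypothetical, and it assumes you have already read the status `type` and the length of `failed_checks` from the response.

```bash
# Hypothetical helper (not part of the API): suggest a next step for one region.
# $1 = status `type`, or empty when the region has no entry in `status`
# $2 = number of entries in `failed_checks` (defaults to 0)
storage_next_step() {
  status_type=${1:-}
  failed_count=${2:-0}
  case "$status_type" in
    active)
      # The bucket is applied, but the latest daily verification may have failed.
      if [ "$failed_count" -gt 0 ]; then echo "fix-checks"; else echo "none"; fi ;;
    pending)
      # Verification is still running; failed checks show what to fix meanwhile.
      if [ "$failed_count" -gt 0 ]; then echo "fix-checks"; else echo "wait"; fi ;;
    failed) echo "resend-bucket" ;;        # retries stopped; send a bucket again
    suspended) echo "contact-anthropic" ;; # approval withdrawn or paused
    not_configured | "") echo "none" ;;    # no bucket set, or no entry at all
    *) echo "review" ;;                    # defensive fallback for other values
  esac
}

storage_next_step active 1 # prints "fix-checks"
storage_next_step failed 2 # prints "resend-bucket"
```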

### Errors

Any method can also return the general [HTTP errors](https://platform.claude.com/docs/en/api/errors?sdk=http).

Each code below is the value of `error.details.error_code` in the response body.

- `cmek_not_approved` (HTTP status 400)

  Anthropic has not approved customer-managed encryption keys for the organization, project or user profile this request applies to, or has paused or withdrawn its approval. If you did not expect this, contact Anthropic.

- `external_key_not_found` (HTTP status 400)

  The organization has no active External Key with this ID. The message names the field.

- `external_key_provider_mismatch` (HTTP status 400)

  The External Key is held by a key management service that this endpoint does not accept. The message names the field and the service that the endpoint accepts.

- `gcp_project_not_verified` (HTTP status 400)

  The organization has not proved that it owns the Google Cloud project that holds the key or bucket. The message names the field.

- `key_profile_mismatch` (HTTP status 400)

  After this request, the External Key and the Workspace would not have the same user profile. A key and its Workspace must have the same user profile, or both have none.

- `organization_not_eligible` (HTTP status 400)

  The feature is not offered to this organization. The error's `message` names the kind of organization or, when it names none, tells you to contact your Anthropic account team.

- `region_not_supported` (HTTP status 400)

  The request names a region code that the control does not accept from this organization. The message names the field.

- `storage_not_approved` (HTTP status 400)

  Anthropic has not approved keeping data in a customer-owned storage bucket for the organization, project or user profile this request applies to, or has paused or withdrawn its approval. If you did not expect this, contact Anthropic.

- `sandbox_egress_restricted` (HTTP status 403)

  The request came from a Claude sandbox with restricted network access, and such a sandbox is not allowed to make this request. Send it from outside the sandbox, or from a sandbox with unrestricted network access.

- `gcp_project_controlled_by_another_organization` (HTTP status 409)

  Another organization has data controls turned on for this Google Cloud project, or turned them off recently. The message says how long to wait.

- `storage_in_use` (HTTP status 409)

  The bucket is already in use, or was in use recently. Name a different bucket.

- `authorization_check_unavailable` (HTTP status 503)

  One of the organization's approvals from Anthropic could not be read, so nothing was changed. Retry the request. If the response includes a `Retry-After` header, wait that long first.
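
Of the codes above, only `authorization_check_unavailable` asks for a plain retry. The sketch below groups the codes by what a caller might do next. The helper names, the output labels, and the 30-second fallback delay are assumptions, and it assumes `Retry-After` is given in seconds.

```bash
# Hypothetical helper: map `error.details.error_code` to a suggested action.
error_action() {
  case "${1:-}" in
    authorization_check_unavailable) echo "retry" ;;
    gcp_project_controlled_by_another_organization) echo "wait-per-message" ;;
    cmek_not_approved | storage_not_approved) echo "contact-anthropic" ;;
    organization_not_eligible) echo "read-message" ;;
    gcp_project_not_verified) echo "prove-ownership" ;;
    sandbox_egress_restricted) echo "send-from-elsewhere" ;;
    external_key_not_found | external_key_provider_mismatch | \
      key_profile_mismatch | region_not_supported | storage_in_use)
      echo "change-request" ;;
    *) echo "see-general-http-errors" ;;
  esac
}

# Hypothetical helper: seconds to wait before a retry.
# Assumption: fall back to 30 seconds when `Retry-After` is absent or not a number.
retry_delay() {
  case "${1:-}" in
    "" | *[!0-9]*) echo 30 ;;
    *) echo "$1" ;;
  esac
}

error_action storage_in_use # prints "change-request"
retry_delay 5               # prints "5"
```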

### Example

```bash
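# Passing -d makes curl send a POST request.
# Replace the empty body with `cmek`, `storage`, or both.
curl "https://api.anthropic.com/v1/organizations/providers/google/projects/$PROJECT_NUMBER/data_controls" \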
    -H 'Content-Type: application/json' \
    -H 'anthropic-version: 2026-10-21' \
    -H 'anthropic-beta: google-managed-data-controls-2026-09-01' \
    -H "Authorization: Bearer $ANTHROPIC_API_KEY" \
    -d '{}'
```
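
The path takes the project's number, not its project ID, so a script may want to check that before it sends anything. This minimal sketch wraps the request above in a hypothetical `update_data_controls` function that reuses the same URL and headers and takes the JSON body as an argument.

```bash
# Hypothetical wrapper around the curl request shown above.
# $1 = project number (digits only), $2 = JSON request body
update_data_controls() {
  project_number=${1:-}
  body=${2:-}
  case "$project_number" in
    "" | *[!0-9]*)
      echo "expected a project number, not a project ID" >&2
      return 1 ;;
  esac
  curl --silent --show-error \
    "https://api.anthropic.com/v1/organizations/providers/google/projects/$project_number/data_controls" \
    -H 'Content-Type: application/json' \
    -H 'anthropic-version: 2026-10-21' \
    -H 'anthropic-beta: google-managed-data-controls-2026-09-01' \
    -H "Authorization: Bearer $ANTHROPIC_API_KEY" \
    -d "$body"
}
```

For example, `update_data_controls 123456789012 '{"cmek":{"type":"enabled","external_key_ids":{"us":"ekey_01SDCCSbTxrXDpWc1phhtcfK"}}}'` would ask the `us` region to use that key.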

#### Response (200)

```json
{
  "cmek": {
    "retired_keys": [
      {
        "expires_at": "2019-12-27T18:11:19.117Z",
        "external_key_id": "ekey_01SDCCSbTxrXDpWc1phhtcfK",
        "region": "us"
      }
    ],
    "type": "disabled"
  },
  "project_number": "123456789012",
  "storage": {
    "retired_buckets": [
      {
        "bucket_name": "bucket_name",
        "expires_at": "2019-12-27T18:11:19.117Z",
        "project_number": "project_number",
        "region": "us"
      }
    ],
    "type": "disabled"
  },
  "type": "google_managed_project_data_controls",
  "updated_at": "2019-12-27T18:11:19.117Z"
}
```

## Domain types

### Beta Google Managed Project Bucket Reference

- `BetaGoogleManagedProjectBucketReference object`

  A Cloud Storage bucket, named by the project that holds it and by its own name.

  - `bucket_name: string`

    The bucket's Cloud Storage name.

  - `project_number: string`

    The number of the Google Cloud project that holds the bucket, in decimal.

### Beta Google Managed Project CMEK Control

- `BetaGoogleManagedProjectCMEKControl = BetaGoogleManagedProjectCMEKDisabled or BetaGoogleManagedProjectCMEKEnabled`

  The customer-managed encryption key control: the key in your Google Cloud KMS that is set for each region. It covers the project's requests that name no user profile, and those that name a user profile with no key of its own for the project.

  - `BetaGoogleManagedProjectCMEKDisabled object`

    The control is off and has no keys.

    - `type: "disabled"`

      default: disabled

    - `retired_keys: array of BetaGoogleManagedProjectRetiredKey`

      Keys that a region has retired, earliest `expires_at` first.

      - `expires_at: string`

        When this entry is removed, in RFC 3339 format.

        format: date-time

      - `external_key_id: string`

        The ID of the retired External Key (`ekey_...`).

      - `region: string`

        The code of the region that retired the key.

  - `BetaGoogleManagedProjectCMEKEnabled object`

    The control is on and has a key for at least one region.

    - `type: "enabled"`

      default: enabled

    - `external_key_ids: map[string]`

      The ID of the External Key configured for each region (`ekey_...`), keyed by region code. A region with no key is left out.

    - `retired_keys: array of BetaGoogleManagedProjectRetiredKey`

      Keys that a region has retired, earliest `expires_at` first.

      - `expires_at: string`

        When this entry is removed, in RFC 3339 format.

        format: date-time

      - `external_key_id: string`

        The ID of the retired External Key (`ekey_...`).

      - `region: string`

        The code of the region that retired the key.

    - `status: map[BetaGoogleManagedProjectCMEKRegionStatus]`

      Each region's status for the control, keyed by region code. A region that is not offered to your organization may have no entry. Anthropic may add regions.

      - `BetaGoogleManagedProjectCMEKRegionNotConfigured object`

        No key is set for this region.

        - `type: "not_configured"`

          default: not_configured

        - `effective_external_key_id: string or null`

          The ID of the External Key that the region applies now (`ekey_...`). While a replacement key is `pending` or `failed`, this is the previous key. `null` when the region applies no key.

      - `BetaGoogleManagedProjectCMEKRegionPending object`

        The region is validating the configured key, or the key has passed validation and the region has not started to apply it.

        - `type: "pending"`

          default: pending

        - `effective_external_key_id: string or null`

          The ID of the External Key that the region applies now (`ekey_...`). While a replacement key is `pending` or `failed`, this is the previous key. `null` when the region applies no key.

        - `error: string or null`

          Why the latest validation attempt failed. `null` when no attempt has failed.

      - `BetaGoogleManagedProjectCMEKRegionActive object`

        The configured key passed validation, and the region applies it.

        - `type: "active"`

          default: active

        - `effective_external_key_id: string or null`

          The ID of the External Key that the region applies now (`ekey_...`). While a replacement key is `pending` or `failed`, this is the previous key. `null` when the region applies no key.

        - `error: string or null`

          Why Google Cloud KMS refused the region's latest use of the key. `null` when the region has no refusal to report. A `null` does not mean that the key works.

        - `last_checked_at: string or null`

          When the region last received a successful response from Google Cloud KMS for the key, in RFC 3339 format. `null` when it has none to report.

          format: date-time

        - `validated_at: string`

          When the status last became `active`, in RFC 3339 format.

          format: date-time

      - `BetaGoogleManagedProjectCMEKRegionFailed object`

        The region stopped retrying validation before the configured key passed. To restart validation, send the region a key again. It can be the same key.

        - `type: "failed"`

          default: failed

        - `effective_external_key_id: string or null`

          The ID of the External Key that the region applies now (`ekey_...`). While a replacement key is `pending` or `failed`, this is the previous key. `null` when the region applies no key.

        - `error: string`

          Why the region cannot use the configured key.

      - `BetaGoogleManagedProjectCMEKRegionSuspended object`

        Anthropic has withdrawn or paused its approval of customer-managed keys for this project, so the region does not apply the control.

        - `type: "suspended"`

          default: suspended

        - `effective_external_key_id: string or null`

          The ID of the External Key that the region applies now (`ekey_...`). While a replacement key is `pending` or `failed`, this is the previous key. `null` when the region applies no key.
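
The coverage rule for this control can be read as a two-part condition. This is a sketch of that reading only; the `project_control_covers` helper and the profile and key values are hypothetical.

```bash
# Hypothetical helper: does the project-level key control cover a request?
# $1 = user profile the request names (empty for none)
# $2 = that profile's own key for the project (empty for none)
project_control_covers() {
  if [ -z "${1:-}" ] || [ -z "${2:-}" ]; then
    echo "yes" # no profile named, or the profile has no key of its own
  else
    echo "no"  # the named profile has its own key for the project
  fi
}

project_control_covers "" ""                # prints "yes"
project_control_covers profile_a ekey_other # prints "no"
```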

### Beta Google Managed Project CMEK Control Params

- `BetaGoogleManagedProjectCMEKControlParams = BetaGoogleManagedProjectCMEKDisabledParams or BetaGoogleManagedProjectCMEKEnabledParams`

  The customer-managed encryption key control. Leave it out to keep the control as it is. Send `cmek`, `storage`, or both.

  - `BetaGoogleManagedProjectCMEKDisabledParams object`

    Turns the control off and removes every region's key.

    - `type: "disabled"`

  - `BetaGoogleManagedProjectCMEKEnabledParams object`

    Turns the control on, or changes its keys while it is on.

    - `type: "enabled"`

    - `external_key_ids: optional map[string]`

      The External Key to use in each region, keyed by region code, such as `us` or `eu`. An External Key ID (`ekey_...`) sets that region's key, `null` removes it, and a region you leave out keeps its key. While the control is on, at least one region must have a key.
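
A request body can set one region's key, remove another's, and leave the rest alone. This minimal sketch builds such a body. The `cmek_enabled_params` helper, its `region=key` argument form, and `ekey_new` are hypothetical, and it assumes the values contain no characters that need JSON escaping.

```bash
# Hypothetical helper: build a `cmek` body from region=key arguments.
# Pass region=null to remove a region's key; omit a region to keep its key.
# Assumption: region codes and key IDs need no JSON escaping.
cmek_enabled_params() {
  entries=""
  for pair in "$@"; do
    region=${pair%%=*}
    key=${pair#*=}
    # JSON null is unquoted; key IDs are strings.
    if [ "$key" = "null" ]; then value="null"; else value="\"$key\""; fi
    entries="${entries:+$entries,}\"$region\":$value"
  done
  printf '{"cmek":{"type":"enabled","external_key_ids":{%s}}}\n' "$entries"
}

cmek_enabled_params us=ekey_new eu=null
# prints {"cmek":{"type":"enabled","external_key_ids":{"us":"ekey_new","eu":null}}}
```

The body omits `storage`, so it addresses only the key control.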

### Beta Google Managed Project CMEK Disabled

- `BetaGoogleManagedProjectCMEKDisabled object`

  The control is off and has no keys.

  - `type: "disabled"`

    default: disabled

  - `retired_keys: array of BetaGoogleManagedProjectRetiredKey`

    Keys that a region has retired, earliest `expires_at` first.

    - `expires_at: string`

      When this entry is removed, in RFC 3339 format.

      format: date-time

    - `external_key_id: string`

      The ID of the retired External Key (`ekey_...`).

    - `region: string`

      The code of the region that retired the key.

### Beta Google Managed Project CMEK Disabled Params

- `BetaGoogleManagedProjectCMEKDisabledParams object`

  Turns the control off and removes every region's key.

  - `type: "disabled"`

### Beta Google Managed Project CMEK Enabled

- `BetaGoogleManagedProjectCMEKEnabled object`

  The control is on and has a key for at least one region.

  - `type: "enabled"`

    default: enabled

  - `external_key_ids: map[string]`

    The ID of the External Key configured for each region (`ekey_...`), keyed by region code. A region with no key is left out.

  - `retired_keys: array of BetaGoogleManagedProjectRetiredKey`

    Keys that a region has retired, earliest `expires_at` first.

    - `expires_at: string`

      When this entry is removed, in RFC 3339 format.

      format: date-time

    - `external_key_id: string`

      The ID of the retired External Key (`ekey_...`).

    - `region: string`

      The code of the region that retired the key.

  - `status: map[BetaGoogleManagedProjectCMEKRegionStatus]`

    Each region's status for the control, keyed by region code. A region that is not offered to your organization may have no entry. Anthropic may add regions.

    - `BetaGoogleManagedProjectCMEKRegionNotConfigured object`

      No key is set for this region.

      - `type: "not_configured"`

        default: not_configured

      - `effective_external_key_id: string or null`

        The ID of the External Key that the region applies now (`ekey_...`). While a replacement key is `pending` or `failed`, this is the previous key. `null` when the region applies no key.

    - `BetaGoogleManagedProjectCMEKRegionPending object`

      The region is validating the configured key, or the key has passed validation and the region has not started to apply it.

      - `type: "pending"`

        default: pending

      - `effective_external_key_id: string or null`

        The ID of the External Key that the region applies now (`ekey_...`). While a replacement key is `pending` or `failed`, this is the previous key. `null` when the region applies no key.

      - `error: string or null`

        Why the latest validation attempt failed. `null` when no attempt has failed.

    - `BetaGoogleManagedProjectCMEKRegionActive object`

      The configured key passed validation, and the region applies it.

      - `type: "active"`

        default: active

      - `effective_external_key_id: string or null`

        The ID of the External Key that the region applies now (`ekey_...`). While a replacement key is `pending` or `failed`, this is the previous key. `null` when the region applies no key.

      - `error: string or null`

        Why Google Cloud KMS refused the region's latest use of the key. `null` when the region has no refusal to report. A `null` does not mean that the key works.

      - `last_checked_at: string or null`

        When the region last received a successful response from Google Cloud KMS for the key, in RFC 3339 format. `null` when it has none to report.

        format: date-time

      - `validated_at: string`

        When the status last became `active`, in RFC 3339 format.

        format: date-time

    - `BetaGoogleManagedProjectCMEKRegionFailed object`

      The region stopped retrying validation before the configured key passed. To restart validation, send the region a key again. It can be the same key.

      - `type: "failed"`

        default: failed

      - `effective_external_key_id: string or null`

        The ID of the External Key that the region applies now (`ekey_...`). While a replacement key is `pending` or `failed`, this is the previous key. `null` when the region applies no key.

      - `error: string`

        Why the region cannot use the configured key.

    - `BetaGoogleManagedProjectCMEKRegionSuspended object`

      Anthropic has withdrawn or paused its approval of customer-managed keys for this project, so the region does not apply the control.

      - `type: "suspended"`

        default: suspended

      - `effective_external_key_id: string or null`

        The ID of the External Key that the region applies now (`ekey_...`). While a replacement key is `pending` or `failed`, this is the previous key. `null` when the region applies no key.
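
The key configured in `external_key_ids` and the key in `effective_external_key_id` can differ while a replacement is `pending` or `failed`. As a sketch, comparing the two shows whether a key change has taken effect in a region. The helper name, its labels, and the key IDs are hypothetical, and a JSON `null` is assumed to arrive as the string `null`.

```bash
# Hypothetical helper: compare a region's configured and effective keys.
# $1 = the region's entry in `external_key_ids`
# $2 = the region's `effective_external_key_id` ("null" when none)
key_rollout_state() {
  if [ "$2" = "null" ]; then
    echo "no-key-applied"
  elif [ "$1" = "$2" ]; then
    echo "configured-key-applied"
  else
    echo "previous-key-applied" # the replacement has not taken effect
  fi
}

key_rollout_state ekey_new ekey_old # prints "previous-key-applied"
```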

### Beta Google Managed Project CMEK Enabled Params

- `BetaGoogleManagedProjectCMEKEnabledParams object`

  Turns the control on, or changes its keys while it is on.

  - `type: "enabled"`

  - `external_key_ids: optional map[string]`

    The External Key to use in each region, keyed by region code, such as `us` or `eu`. An External Key ID (`ekey_...`) sets that region's key, `null` removes it, and a region you leave out keeps its key. While the control is on, at least one region must have a key.
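
Because an update merges with the existing keys, it can help to preview the result locally and confirm that at least one key remains. This is a sketch of the merge rule as described above, not the server's implementation; the `preview_keys` helper, its space-separated `region=key` lists, and the key IDs are hypothetical.

```bash
# Hypothetical helper: preview the keys left after an update.
# $1 = current keys, $2 = requested changes (space-separated region=key pairs)
preview_keys() {
  current=$1
  changes=$2
  result=""
  for pair in $current; do
    region=${pair%%=*}
    case " $changes" in
      *" $region="*) ;;             # named in the update; handled in the next loop
      *) result="$result $pair" ;;  # left out, so it keeps its key
    esac
  done
  for pair in $changes; do
    # A null value removes the key; any other value sets it.
    [ "${pair#*=}" = "null" ] || result="$result $pair"
  done
  if [ -z "$result" ]; then
    echo "at least one region must have a key while the control is on" >&2
    return 1
  fi
  echo "${result# }"
}

preview_keys "us=ekey_a eu=ekey_b" "eu=null sg=ekey_c" # prints "us=ekey_a sg=ekey_c"
```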

### Beta Google Managed Project CMEK Region Active

- `BetaGoogleManagedProjectCMEKRegionActive object`

  The configured key passed validation, and the region applies it.

  - `type: "active"`

    default: active

  - `effective_external_key_id: string or null`

    The ID of the External Key that the region applies now (`ekey_...`). While a replacement key is `pending` or `failed`, this is the previous key. `null` when the region applies no key.

  - `error: string or null`

    Why Google Cloud KMS refused the region's latest use of the key. `null` when the region has no refusal to report. A `null` does not mean that the key works.

  - `last_checked_at: string or null`

    When the region last received a successful response from Google Cloud KMS for the key, in RFC 3339 format. `null` when it has none to report.

    format: date-time

  - `validated_at: string`

    When the status last became `active`, in RFC 3339 format.

    format: date-time
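
Since a `null` `error` does not prove that the key works, a monitor might also look at how recent `last_checked_at` is. This sketch assumes both timestamps are UTC in the same format (so string order matches time order) and that `null` arrives as the string `null`. The helper, its labels, and the cutoff are hypothetical.

```bash
# Hypothetical helper: summarize the evidence about an active region's key.
# $1 = `error`, $2 = `last_checked_at`, $3 = oldest timestamp you still trust
# Assumption: $2 and $3 are UTC timestamps in the same format.
key_evidence() {
  if [ "$1" != "null" ]; then
    echo "refused"            # Cloud KMS refused the latest use of the key
  elif [ "$2" = "null" ]; then
    echo "unknown"            # no successful response to report
  elif [ "$2" \< "$3" ]; then
    echo "stale"              # last success is older than the cutoff
  else
    echo "recently-confirmed"
  fi
}

key_evidence null 2019-12-27T18:11:19.117Z 2019-12-28T00:00:00.000Z # prints "stale"
```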

### Beta Google Managed Project CMEK Region Failed

- `BetaGoogleManagedProjectCMEKRegionFailed object`

  The region stopped retrying validation before the configured key passed. To restart validation, send the region a key again. It can be the same key.

  - `type: "failed"`

    default: failed

  - `effective_external_key_id: string or null`

    The ID of the External Key that the region applies now (`ekey_...`). While a replacement key is `pending` or `failed`, this is the previous key. `null` when the region applies no key.

  - `error: string`

    Why the region cannot use the configured key.

### Beta Google Managed Project CMEK Region Not Configured

- `BetaGoogleManagedProjectCMEKRegionNotConfigured object`

  No key is set for this region.

  - `type: "not_configured"`

    default: not_configured

  - `effective_external_key_id: string or null`

    The ID of the External Key that the region applies now (`ekey_...`). While a replacement key is `pending` or `failed`, this is the previous key. `null` when the region applies no key.

### Beta Google Managed Project CMEK Region Pending

- `BetaGoogleManagedProjectCMEKRegionPending object`

  The region is validating the configured key, or the key has passed validation and the region has not started to apply it.

  - `type: "pending"`

    default: pending

  - `effective_external_key_id: string or null`

    The ID of the External Key that the region applies now (`ekey_...`). While a replacement key is `pending` or `failed`, this is the previous key. `null` when the region applies no key.

  - `error: string or null`

    Why the latest validation attempt failed. `null` when no attempt has failed.
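
A `pending` region has not yet applied the configured key, so a script may poll the GET endpoint until the status changes. This is a minimal sketch: both function names and the attempt and delay values are assumptions, and it assumes `jq` is installed and `PROJECT_NUMBER` and `ANTHROPIC_API_KEY` are set.

```bash
# Hypothetical helper: print one region's CMEK status type (assumes jq).
read_cmek_status() {
  response=$(curl --silent --show-error --fail \
    "https://api.anthropic.com/v1/organizations/providers/google/projects/$PROJECT_NUMBER/data_controls" \
    -H 'anthropic-version: 2026-10-21' \
    -H 'anthropic-beta: google-managed-data-controls-2026-09-01' \
    -H "Authorization: Bearer $ANTHROPIC_API_KEY") || return 1
  printf '%s' "$response" | jq -r --arg r "$1" '.cmek.status[$r].type // "no_entry"'
}

# Hypothetical helper: poll until the status is no longer `pending`.
# $1 = region, $2 = maximum attempts, $3 = seconds between attempts
# Returns 0 when settled, 1 when still pending, 2 when a read fails.
wait_for_region() {
  attempt=1
  while [ "$attempt" -le "$2" ]; do
    status_type=$(read_cmek_status "$1") || return 2
    if [ "$status_type" != "pending" ]; then
      echo "$status_type"
      return 0
    fi
    sleep "$3"
    attempt=$((attempt + 1))
  done
  echo "pending"
  return 1
}
```

For example, `wait_for_region us 20 30` checks up to 20 times, 30 seconds apart. A settled status can be `failed` or `suspended` as well as `active`, so check the printed value.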

### Beta Google Managed Project CMEK Region Status

- `BetaGoogleManagedProjectCMEKRegionStatus = BetaGoogleManagedProjectCMEKRegionNotConfigured or BetaGoogleManagedProjectCMEKRegionPending or BetaGoogleManagedProjectCMEKRegionActive or 2 more`

  - `BetaGoogleManagedProjectCMEKRegionNotConfigured object`

    No key is set for this region.

    - `type: "not_configured"`

      default: not_configured

    - `effective_external_key_id: string or null`

      The ID of the External Key that the region applies now (`ekey_...`). While a replacement key is `pending` or `failed`, this is the previous key. `null` when the region applies no key.

  - `BetaGoogleManagedProjectCMEKRegionPending object`

    The region is validating the configured key, or the key has passed validation and the region has not started to apply it.

    - `type: "pending"`

      default: pending

    - `effective_external_key_id: string or null`

      The ID of the External Key that the region applies now (`ekey_...`). While a replacement key is `pending` or `failed`, this is the previous key. `null` when the region applies no key.

    - `error: string or null`

      Why the latest validation attempt failed. `null` when no attempt has failed.

  - `BetaGoogleManagedProjectCMEKRegionActive object`

    The configured key passed validation, and the region applies it.

    - `type: "active"`

      default: active

    - `effective_external_key_id: string or null`

      The ID of the External Key that the region applies now (`ekey_...`). While a replacement key is `pending` or `failed`, this is the previous key. `null` when the region applies no key.

    - `error: string or null`

      Why Google Cloud KMS refused the region's latest use of the key. `null` when the region has no refusal to report. A `null` does not mean that the key works.

    - `last_checked_at: string or null`

      When the region last received a successful response from Google Cloud KMS for the key, in RFC 3339 format. `null` when it has none to report.

      format: date-time

    - `validated_at: string`

      When the status last became `active`, in RFC 3339 format.

      format: date-time

  - `BetaGoogleManagedProjectCMEKRegionFailed object`

    The region stopped retrying validation before the configured key passed. To restart validation, send the region a key again. It can be the same key.

    - `type: "failed"`

      default: failed

    - `effective_external_key_id: string or null`

      The ID of the External Key that the region applies now (`ekey_...`). While a replacement key is `pending` or `failed`, this is the previous key. `null` when the region applies no key.

    - `error: string`

      Why the region cannot use the configured key.

  - `BetaGoogleManagedProjectCMEKRegionSuspended object`

    Anthropic has withdrawn or paused its approval of customer-managed keys for this project, so the region does not apply the control.

    - `type: "suspended"`

      default: suspended

    - `effective_external_key_id: string or null`

      The ID of the External Key that the region applies now (`ekey_...`). While a replacement key is `pending` or `failed`, this is the previous key. `null` when the region applies no key.

### Beta Google Managed Project CMEK Region Suspended

- `BetaGoogleManagedProjectCMEKRegionSuspended object`

  Anthropic has withdrawn or paused its approval of customer-managed keys for this project, so the region does not apply the control.

  - `type: "suspended"`

    default: suspended

  - `effective_external_key_id: string or null`

    The ID of the External Key that the region applies now (`ekey_...`). While a replacement key is `pending` or `failed`, this is the previous key. `null` when the region applies no key.

### Beta Google Managed Project Data Controls
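
The object description that follows maps Google endpoints to region codes. This sketch expresses that mapping as a lookup. The `region_for_endpoint` helper is hypothetical, and it assumes the multi-region and global endpoints are passed in as `us`, `eu`, and `global`.

```bash
# Hypothetical helper: map an endpoint location to its region code.
# Assumption: multi-region and global endpoints are labeled us, eu, and global.
region_for_endpoint() {
  case "${1:-}" in
    us | us-*) echo "us" ;;
    eu | europe-*) echo "eu" ;;
    asia-southeast1) echo "sg" ;;
    global) echo "global" ;;
    *)
      # Anthropic may add regions, so fail instead of guessing.
      echo "no known region for: ${1:-}" >&2
      return 1 ;;
  esac
}

region_for_endpoint europe-west1 # prints "eu"
```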

- `BetaGoogleManagedProjectDataControls object`

  A Google Cloud project's encryption key and storage bucket settings for Claude on Google Cloud's Agent Platform. Your organization has one of these objects for each Google Cloud project that it has proved it owns. You can read and update it, but not create or delete it.

  Keys and buckets are set for each region. A request's region depends on the Google endpoint it is sent to:

  - `us` is the US multi-region endpoint and the regional endpoint of every location whose name starts with `us-`.

  - `eu` is the EU multi-region endpoint and the regional endpoint of every location whose name starts with `europe-`.

  - `sg` is the `asia-southeast1` regional endpoint.

  - `global` is the global endpoint, wherever Google serves the request.

  Anthropic may add regions.

  - `type: "google_managed_project_data_controls"`

    Object type. Always `google_managed_project_data_controls`.

    default: google_managed_project_data_controls

  - `cmek: BetaGoogleManagedProjectCMEKControl`

    The customer-managed encryption key control: the key in your Google Cloud KMS that is set for each region. It covers the project's requests that name no user profile, and those that name a user profile with no key of its own for the project.

    - `BetaGoogleManagedProjectCMEKDisabled object`

      The control is off and has no keys.

      - `type: "disabled"`

        default: disabled

      - `retired_keys: array of BetaGoogleManagedProjectRetiredKey`

        Keys that a region has retired, earliest `expires_at` first.

        - `expires_at: string`

          When this entry is removed, in RFC 3339 format.

          format: date-time

        - `external_key_id: string`

          The ID of the retired External Key (`ekey_...`).

        - `region: string`

          The code of the region that retired the key.

    - `BetaGoogleManagedProjectCMEKEnabled object`

      The control is on and has a key for at least one region.

      - `type: "enabled"`

        default: enabled

      - `external_key_ids: map[string]`

        The ID of the External Key configured for each region (`ekey_...`), keyed by region code. A region with no key is left out.

      - `retired_keys: array of BetaGoogleManagedProjectRetiredKey`

        Keys that a region has retired, earliest `expires_at` first.

        - `expires_at: string`

          When this entry is removed, in RFC 3339 format.

          format: date-time

        - `external_key_id: string`

          The ID of the retired External Key (`ekey_...`).

        - `region: string`

          The code of the region that retired the key.

      - `status: map[BetaGoogleManagedProjectCMEKRegionStatus]`

        Each region's status for the control, keyed by region code. A region that is not offered to your organization may have no entry. Anthropic may add regions.

        - `BetaGoogleManagedProjectCMEKRegionNotConfigured object`

          No key is set for this region.

          - `type: "not_configured"`

            default: not_configured

          - `effective_external_key_id: string or null`

            The ID of the External Key that the region applies now (`ekey_...`). While a replacement key is `pending` or `failed`, this is the previous key. `null` when the region applies no key.

        - `BetaGoogleManagedProjectCMEKRegionPending object`

          The region is validating the configured key, or the key has passed validation and the region has not started to apply it.

          - `type: "pending"`

            default: pending

          - `effective_external_key_id: string or null`

            The ID of the External Key that the region applies now (`ekey_...`). While a replacement key is `pending` or `failed`, this is the previous key. `null` when the region applies no key.

          - `error: string or null`

            Why the latest validation attempt failed. `null` when no attempt has failed.

        - `BetaGoogleManagedProjectCMEKRegionActive object`

          The configured key passed validation, and the region applies it.

          - `type: "active"`

            default: active

          - `effective_external_key_id: string or null`

            The ID of the External Key that the region applies now (`ekey_...`). While a replacement key is `pending` or `failed`, this is the previous key. `null` when the region applies no key.

          - `error: string or null`

            Why Google Cloud KMS refused the region's latest use of the key. `null` when the region has no refusal to report. A `null` does not mean that the key works.

          - `last_checked_at: string or null`

            When the region last received a successful response from Google Cloud KMS for the key, in RFC 3339 format. `null` when it has none to report.

            format: date-time

          - `validated_at: string`

            When the status last became `active`, in RFC 3339 format.

            format: date-time

        - `BetaGoogleManagedProjectCMEKRegionFailed object`

          The region stopped retrying validation before the configured key passed. To restart validation, send a key for the region again; it can be the same key.

          - `type: "failed"`

            default: failed

          - `effective_external_key_id: string or null`

            The ID of the External Key that the region applies now (`ekey_...`). While a replacement key is `pending` or `failed`, this is the previous key. `null` when the region applies no key.

          - `error: string`

            Why the region cannot use the configured key.

        - `BetaGoogleManagedProjectCMEKRegionSuspended object`

          Anthropic has withdrawn or paused its approval of customer-managed keys for this project, so the region does not apply the control.

          - `type: "suspended"`

            default: suspended

          - `effective_external_key_id: string or null`

            The ID of the External Key that the region applies now (`ekey_...`). While a replacement key is `pending` or `failed`, this is the previous key. `null` when the region applies no key.

  - `project_number: string`

    The number of the Google Cloud project that these controls belong to, in decimal.

  - `storage: BetaGoogleManagedProjectStorageControl`

    The customer-owned storage control: the Cloud Storage bucket that you set for each region. It covers the project's requests that name no user profile, and requests that name a user profile with no bucket of its own for the project.

    - `BetaGoogleManagedProjectStorageDisabled object`

      The control is off and has no buckets.

      - `type: "disabled"`

        default: disabled

      - `retired_buckets: array of BetaGoogleManagedProjectRetiredBucket`

        Buckets that a region has retired, earliest `expires_at` first.

        - `bucket_name: string`

          The bucket's Cloud Storage name.

        - `expires_at: string`

          When this entry is removed, in RFC 3339 format.

          format: date-time

        - `project_number: string`

          The number of the Google Cloud project that holds the bucket, in decimal.

        - `region: string`

          The code of the region that retired the bucket.

    - `BetaGoogleManagedProjectStorageEnabled object`

      The control is on and has a bucket for at least one region.

      - `type: "enabled"`

        default: enabled

      - `buckets: map[BetaGoogleManagedProjectStorageBucket]`

        The bucket configured for each region, keyed by region code. A region with no bucket is left out.

        - `bucket_name: string`

          The bucket's Cloud Storage name.

        - `kms_key_name: string or null`

          The resource name of the Cloud KMS key that the bucket uses by default to encrypt objects. `null` until the region has confirmed the bucket, or when the bucket has no default key.

        - `location: string or null`

          The bucket's location, as Cloud Storage reports it. `null` until the region has confirmed the bucket.

        - `project_id: string or null`

          The ID of the project that holds the bucket. `null` until the region has confirmed the bucket.

        - `project_number: string`

          The number of the Google Cloud project that holds the bucket, in decimal.

      - `retired_buckets: array of BetaGoogleManagedProjectRetiredBucket`

        Buckets that a region has retired, earliest `expires_at` first.

        - `bucket_name: string`

          The bucket's Cloud Storage name.

        - `expires_at: string`

          When this entry is removed, in RFC 3339 format.

          format: date-time

        - `project_number: string`

          The number of the Google Cloud project that holds the bucket, in decimal.

        - `region: string`

          The code of the region that retired the bucket.

      - `status: map[BetaGoogleManagedProjectStorageRegionStatus]`

        Each region's status for the control, keyed by region code. A region that is not offered to your organization may have no entry, and Anthropic may add regions.

        - `BetaGoogleManagedProjectStorageRegionNotConfigured object`

          No bucket is set for this region.

          - `type: "not_configured"`

            default: not_configured

          - `effective_bucket: BetaGoogleManagedProjectEffectiveBucket or null`

            The bucket that the region applies now. While a replacement bucket is `pending` or `failed`, this is the previous bucket. `null` when the region applies no bucket.

            - `bucket_name: string`

              The bucket's Cloud Storage name.

            - `project_number: string`

              The number of the Google Cloud project that holds the bucket, in decimal.

        - `BetaGoogleManagedProjectStorageRegionPending object`

          The region is verifying the configured bucket.

          - `type: "pending"`

            default: pending

          - `effective_bucket: BetaGoogleManagedProjectEffectiveBucket or null`

            The bucket that the region applies now. While a replacement bucket is `pending` or `failed`, this is the previous bucket. `null` when the region applies no bucket.

          - `failed_checks: array of BetaGoogleManagedProjectStorageFailedCheck`

            The checks that the latest reported verification attempt failed. Empty when none has failed.

            - `check: "bucket_settings" or "deletion_policy" or "encryption" or 8 more`

              Which check failed, such as `label_mismatch` or `grant_mismatch`. Anthropic may add values.

              - `"bucket_settings"`

              - `"deletion_policy"`

              - `"encryption"`

              - `"grant_mismatch"`

              - `"kms_key_refused"`

              - `"label_mismatch"`

              - `"lifecycle_rules"`

              - `"location_mismatch"`

              - `"probe_failed"`

              - `"project_not_verified"`

              - `"versioning"`

            - `message: string`

              What failed and, where you can fix it, what to change.

            - `role: "ingest" or "maintenance" or "media_erasure" or 2 more or null`

              For a check on one of the accounts that Anthropic uses to reach the bucket, the kind of access that account has, such as `ingest`. `null` for any other check. Anthropic may add values.

              - `"ingest"`

              - `"maintenance"`

              - `"media_erasure"`

              - `"read"`

              - `"verify"`

        - `BetaGoogleManagedProjectStorageRegionActive object`

          The configured bucket passed verification, and the region applies it.

          - `type: "active"`

            default: active

          - `effective_bucket: BetaGoogleManagedProjectEffectiveBucket or null`

            The bucket that the region applies now. While a replacement bucket is `pending` or `failed`, this is the previous bucket. `null` when the region applies no bucket.

          - `failed_checks: array of BetaGoogleManagedProjectStorageFailedCheck`

            The checks that the latest reported daily verification failed. Empty when it passed.

            - `check: "bucket_settings" or "deletion_policy" or "encryption" or 8 more`

              Which check failed, such as `label_mismatch` or `grant_mismatch`. Anthropic may add values.

            - `message: string`

              What failed and, where you can fix it, what to change.

            - `role: "ingest" or "maintenance" or "media_erasure" or 2 more or null`

              For a check on one of the accounts that Anthropic uses to reach the bucket, the kind of access that account has, such as `ingest`. `null` for any other check. Anthropic may add values.

          - `validated_at: string`

            When the status last became `active`, in RFC 3339 format.

            format: date-time

        - `BetaGoogleManagedProjectStorageRegionFailed object`

          The region stopped retrying verification before the configured bucket passed. To restart verification, send a bucket for the region again; it can be the same bucket.

          - `type: "failed"`

            default: failed

          - `effective_bucket: BetaGoogleManagedProjectEffectiveBucket or null`

            The bucket that the region applies now. While a replacement bucket is `pending` or `failed`, this is the previous bucket. `null` when the region applies no bucket.

          - `failed_checks: array of BetaGoogleManagedProjectStorageFailedCheck`

            The checks that the last reported verification attempt failed.

            - `check: "bucket_settings" or "deletion_policy" or "encryption" or 8 more`

              Which check failed, such as `label_mismatch` or `grant_mismatch`. Anthropic may add values.

            - `message: string`

              What failed and, where you can fix it, what to change.

            - `role: "ingest" or "maintenance" or "media_erasure" or 2 more or null`

              For a check on one of the accounts that Anthropic uses to reach the bucket, the kind of access that account has, such as `ingest`. `null` for any other check. Anthropic may add values.

        - `BetaGoogleManagedProjectStorageRegionSuspended object`

          Anthropic has withdrawn or paused its approval of customer-owned storage for this project, so the region does not apply the control.

          - `type: "suspended"`

            default: suspended

          - `effective_bucket: BetaGoogleManagedProjectEffectiveBucket or null`

            The bucket that the region applies now. While a replacement bucket is `pending` or `failed`, this is the previous bucket. `null` when the region applies no bucket.

  - `updated_at: string`

    When an update last changed a control, or a region's status last changed, in RFC 3339 format. Three kinds of change do not update this field: a region entering or leaving `suspended`, a change to `last_checked_at` alone, and the removal of a retired entry.

    format: date-time
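
The key configured for a region and the key it applies can differ while a replacement is `pending` or `failed`. The following minimal sketch summarizes both for each region, assuming the encryption key control has already been parsed from JSON into a `dict`. The helper `describe_cmek_regions`, the key IDs, and the timestamp are hypothetical.

```python
def describe_cmek_regions(cmek: dict) -> dict:
    """Hypothetical helper: return one summary line per region."""
    if cmek["type"] != "enabled":
        return {}  # A disabled control has no `status` map.
    lines = {}
    for region, status in cmek["status"].items():
        effective = status.get("effective_external_key_id")
        configured = cmek["external_key_ids"].get(region)  # None if no key is set.
        line = f"{status['type']}, applying {effective or 'no key'}"
        if configured is not None and configured != effective:
            line += f", configured {configured}"
        # Only `pending`, `active`, and `failed` carry `error`, so use .get().
        if status.get("error"):
            line += f" ({status['error']})"
        lines[region] = line
    return lines


# Placeholder values, not real key IDs.
cmek = {
    "type": "enabled",
    "external_key_ids": {"us": "ekey_new", "eu": "ekey_eu"},
    "retired_keys": [],
    "status": {
        "us": {"type": "pending", "effective_external_key_id": "ekey_old", "error": None},
        "eu": {
            "type": "active",
            "effective_external_key_id": "ekey_eu",
            "error": None,
            "last_checked_at": None,
            "validated_at": "2026-09-01T00:00:00Z",
        },
    },
}
summary = describe_cmek_regions(cmek)
print(summary["us"])  # pending, applying ekey_old, configured ekey_new
print(summary["eu"])  # active, applying ekey_eu
```

The loop iterates over whatever regions the response contains, so regions that Anthropic adds later need no code change.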

### Beta Google Managed Project Effective Bucket

- `BetaGoogleManagedProjectEffectiveBucket object`

  A Cloud Storage bucket, identified by its name and by the project that holds it.

  - `bucket_name: string`

    The bucket's Cloud Storage name.

  - `project_number: string`

    The number of the Google Cloud project that holds the bucket, in decimal.

### Beta Google Managed Project Retired Bucket

- `BetaGoogleManagedProjectRetiredBucket object`

  A bucket that a region has retired. Until `expires_at`, keep the bucket and Anthropic's access to it as they were when the bucket passed verification.

  - `bucket_name: string`

    The bucket's Cloud Storage name.

  - `expires_at: string`

    When this entry is removed, in RFC 3339 format.

    format: date-time

  - `project_number: string`

    The number of the Google Cloud project that holds the bucket, in decimal.

  - `region: string`

    The code of the region that retired the bucket.
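
A cleanup script could use `expires_at` to avoid touching a retired bucket too early. This is a minimal sketch, assuming `retired_buckets` has been parsed from JSON; the helpers `parse_rfc3339` and `buckets_to_keep`, the bucket names, and the dates are hypothetical.

```python
from datetime import datetime, timezone


def parse_rfc3339(value: str) -> datetime:
    # Hypothetical helper. Python before 3.11 does not accept a trailing "Z".
    return datetime.fromisoformat(value.replace("Z", "+00:00"))


def buckets_to_keep(retired_buckets: list, now: datetime) -> list:
    """Hypothetical helper: names of retired buckets that have not yet expired."""
    return [
        bucket["bucket_name"]
        for bucket in retired_buckets
        if parse_rfc3339(bucket["expires_at"]) > now
    ]


# Placeholder values.
retired = [
    {"bucket_name": "example-old-us", "project_number": "123456789012",
     "region": "us", "expires_at": "2026-10-01T00:00:00Z"},
    {"bucket_name": "example-old-eu", "project_number": "123456789012",
     "region": "eu", "expires_at": "2026-12-01T00:00:00Z"},
]
now = datetime(2026, 11, 1, tzinfo=timezone.utc)
print(buckets_to_keep(retired, now))  # ['example-old-eu']
```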

### Beta Google Managed Project Retired Key

- `BetaGoogleManagedProjectRetiredKey object`

  A key that a region has retired. Keep the key usable until `expires_at`.

  - `expires_at: string`

    When this entry is removed, in RFC 3339 format.

    format: date-time

  - `external_key_id: string`

    The ID of the retired External Key (`ekey_...`).

  - `region: string`

    The code of the region that retired the key.
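
One way to track this obligation is to record, for each key, its `expires_at`. In the sketch below, the helper `keep_usable_until`, the key IDs, and the dates are hypothetical.

```python
from datetime import datetime


def keep_usable_until(retired_keys: list) -> dict:
    """Hypothetical helper: map each key ID to its `expires_at`."""
    deadlines = {}
    for entry in retired_keys:
        # Python before 3.11 does not accept a trailing "Z".
        expires = datetime.fromisoformat(entry["expires_at"].replace("Z", "+00:00"))
        key_id = entry["external_key_id"]
        deadlines[key_id] = expires
    return deadlines


# Placeholder values.
retired = [
    {"external_key_id": "ekey_a", "region": "us", "expires_at": "2026-10-01T00:00:00Z"},
    {"external_key_id": "ekey_b", "region": "us", "expires_at": "2026-10-15T00:00:00Z"},
]
deadlines = keep_usable_until(retired)
print(deadlines["ekey_a"].date())  # 2026-10-01
```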

### Beta Google Managed Project Storage Bucket

- `BetaGoogleManagedProjectStorageBucket object`

  The bucket configured for a region.

  - `bucket_name: string`

    The bucket's Cloud Storage name.

  - `kms_key_name: string or null`

    The resource name of the Cloud KMS key that the bucket uses by default to encrypt objects. `null` until the region has confirmed the bucket, or when the bucket has no default key.

  - `location: string or null`

    The bucket's location, as Cloud Storage reports it. `null` until the region has confirmed the bucket.

  - `project_id: string or null`

    The ID of the project that holds the bucket. `null` until the region has confirmed the bucket.

  - `project_number: string`

    The number of the Google Cloud project that holds the bucket, in decimal.
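
A `null` `kms_key_name` has two possible meanings. This minimal sketch tells them apart by treating a `null` `location` as "not yet confirmed", which assumes `location` is always set once the region confirms the bucket. The helper `default_key_state`, its return labels, and the sample values are hypothetical.

```python
def default_key_state(bucket: dict) -> str:
    """Hypothetical helper: interpret `kms_key_name` for a configured bucket."""
    if bucket["kms_key_name"] is not None:
        return "has_default_key"
    # Assumption: `location` is null only before the region confirms the bucket.
    if bucket["location"] is None:
        return "not_yet_confirmed"
    return "no_default_key"


# Placeholder values.
unconfirmed = {"bucket_name": "example-bucket", "project_number": "123456789012",
               "kms_key_name": None, "location": None, "project_id": None}
confirmed = {**unconfirmed, "location": "US", "project_id": "example-project"}

print(default_key_state(unconfirmed))  # not_yet_confirmed
print(default_key_state(confirmed))  # no_default_key
```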

### Beta Google Managed Project Storage Control

- `BetaGoogleManagedProjectStorageControl = BetaGoogleManagedProjectStorageDisabled or BetaGoogleManagedProjectStorageEnabled`

  The customer-owned storage control: the Cloud Storage bucket that you set for each region. It covers the project's requests that name no user profile, and requests that name a user profile with no bucket of its own for the project.

  - `BetaGoogleManagedProjectStorageDisabled object`

    The control is off and has no buckets.

    - `type: "disabled"`

      default: disabled

    - `retired_buckets: array of BetaGoogleManagedProjectRetiredBucket`

      Buckets that a region has retired, earliest `expires_at` first.

      - `bucket_name: string`

        The bucket's Cloud Storage name.

      - `expires_at: string`

        When this entry is removed, in RFC 3339 format.

        format: date-time

      - `project_number: string`

        The number of the Google Cloud project that holds the bucket, in decimal.

      - `region: string`

        The code of the region that retired the bucket.

  - `BetaGoogleManagedProjectStorageEnabled object`

    The control is on and has a bucket for at least one region.

    - `type: "enabled"`

      default: enabled

    - `buckets: map[BetaGoogleManagedProjectStorageBucket]`

      The bucket configured for each region, keyed by region code. A region with no bucket is left out.

      - `bucket_name: string`

        The bucket's Cloud Storage name.

      - `kms_key_name: string or null`

        The resource name of the Cloud KMS key that the bucket uses by default to encrypt objects. `null` until the region has confirmed the bucket, or when the bucket has no default key.

      - `location: string or null`

        The bucket's location, as Cloud Storage reports it. `null` until the region has confirmed the bucket.

      - `project_id: string or null`

        The ID of the project that holds the bucket. `null` until the region has confirmed the bucket.

      - `project_number: string`

        The number of the Google Cloud project that holds the bucket, in decimal.

    - `retired_buckets: array of BetaGoogleManagedProjectRetiredBucket`

      Buckets that a region has retired, earliest `expires_at` first.

      - `bucket_name: string`

        The bucket's Cloud Storage name.

      - `expires_at: string`

        When this entry is removed, in RFC 3339 format.

        format: date-time

      - `project_number: string`

        The number of the Google Cloud project that holds the bucket, in decimal.

      - `region: string`

        The code of the region that retired the bucket.

    - `status: map[BetaGoogleManagedProjectStorageRegionStatus]`

      Each region's status for the control, keyed by region code. A region that is not offered to your organization may have no entry, and Anthropic may add regions.

      - `BetaGoogleManagedProjectStorageRegionNotConfigured object`

        No bucket is set for this region.

        - `type: "not_configured"`

          default: not_configured

        - `effective_bucket: BetaGoogleManagedProjectEffectiveBucket or null`

          The bucket that the region applies now. While a replacement bucket is `pending` or `failed`, this is the previous bucket. `null` when the region applies no bucket.

          - `bucket_name: string`

            The bucket's Cloud Storage name.

          - `project_number: string`

            The number of the Google Cloud project that holds the bucket, in decimal.

      - `BetaGoogleManagedProjectStorageRegionPending object`

        The region is verifying the configured bucket.

        - `type: "pending"`

          default: pending

        - `effective_bucket: BetaGoogleManagedProjectEffectiveBucket or null`

          The bucket that the region applies now. While a replacement bucket is `pending` or `failed`, this is the previous bucket. `null` when the region applies no bucket.

        - `failed_checks: array of BetaGoogleManagedProjectStorageFailedCheck`

          The checks that the latest reported verification attempt failed. Empty when none has failed.

          - `check: "bucket_settings" or "deletion_policy" or "encryption" or 8 more`

            Which check failed, such as `label_mismatch` or `grant_mismatch`. Anthropic may add values.

            - `"bucket_settings"`

            - `"deletion_policy"`

            - `"encryption"`

            - `"grant_mismatch"`

            - `"kms_key_refused"`

            - `"label_mismatch"`

            - `"lifecycle_rules"`

            - `"location_mismatch"`

            - `"probe_failed"`

            - `"project_not_verified"`

            - `"versioning"`

          - `message: string`

            What failed and, where you can fix it, what to change.

          - `role: "ingest" or "maintenance" or "media_erasure" or 2 more or null`

            For a check on one of the accounts that Anthropic uses to reach the bucket, the kind of access that account has, such as `ingest`. `null` for any other check. Anthropic may add values.

            - `"ingest"`

            - `"maintenance"`

            - `"media_erasure"`

            - `"read"`

            - `"verify"`

      - `BetaGoogleManagedProjectStorageRegionActive object`

        The configured bucket passed verification, and the region applies it.

        - `type: "active"`

          default: active

        - `effective_bucket: BetaGoogleManagedProjectEffectiveBucket or null`

          The bucket that the region applies now. While a replacement bucket is `pending` or `failed`, this is the previous bucket. `null` when the region applies no bucket.

        - `failed_checks: array of BetaGoogleManagedProjectStorageFailedCheck`

          The checks that the latest reported daily verification failed. Empty when it passed.

          - `check: "bucket_settings" or "deletion_policy" or "encryption" or 8 more`

            Which check failed, such as `label_mismatch` or `grant_mismatch`. Anthropic may add values.

          - `message: string`

            What failed and, where you can fix it, what to change.

          - `role: "ingest" or "maintenance" or "media_erasure" or 2 more or null`

            For a check on one of the accounts that Anthropic uses to reach the bucket, the kind of access that account has, such as `ingest`. `null` for any other check. Anthropic may add values.

        - `validated_at: string`

          When the status last became `active`, in RFC 3339 format.

          format: date-time

      - `BetaGoogleManagedProjectStorageRegionFailed object`

        The region stopped retrying verification before the configured bucket passed. To restart verification, send a bucket for the region again; it can be the same bucket.

        - `type: "failed"`

          default: failed

        - `effective_bucket: BetaGoogleManagedProjectEffectiveBucket or null`

          The bucket that the region applies now. While a replacement bucket is `pending` or `failed`, this is the previous bucket. `null` when the region applies no bucket.

        - `failed_checks: array of BetaGoogleManagedProjectStorageFailedCheck`

          The checks that the last reported verification attempt failed.

          - `check: "bucket_settings" or "deletion_policy" or "encryption" or 8 more`

            Which check failed, such as `label_mismatch` or `grant_mismatch`. Anthropic may add values.

          - `message: string`

            What failed and, where you can fix it, what to change.

          - `role: "ingest" or "maintenance" or "media_erasure" or 2 more or null`

            For a check on one of the accounts that Anthropic uses to reach the bucket, the kind of access that account has, such as `ingest`. `null` for any other check. Anthropic may add values.

      - `BetaGoogleManagedProjectStorageRegionSuspended object`

        Anthropic has withdrawn or paused its approval of customer-owned storage for this project, so the region does not apply the control.

        - `type: "suspended"`

          default: suspended

        - `effective_bucket: BetaGoogleManagedProjectEffectiveBucket or null`

          The bucket that the region applies now. While a replacement bucket is `pending` or `failed`, this is the previous bucket. `null` when the region applies no bucket.
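
Comparing `buckets` with each region's `effective_bucket` shows where the configured bucket is not the one in use. This is a minimal sketch over a storage control parsed from JSON; the helpers `bucket_id` and `mismatched_regions` and the sample values are hypothetical.

```python
def bucket_id(bucket):
    """Hypothetical helper: reduce a bucket object to a comparable pair."""
    if bucket is None:
        return None
    return (bucket["project_number"], bucket["bucket_name"])


def mismatched_regions(storage: dict) -> dict:
    """Hypothetical helper: map region to (configured, effective) where they differ."""
    if storage["type"] != "enabled":
        return {}  # A disabled control has no `buckets` or `status`.
    result = {}
    for region, status in storage["status"].items():
        configured = bucket_id(storage["buckets"].get(region))
        effective = bucket_id(status.get("effective_bucket"))
        if configured != effective:
            result[region] = (configured, effective)
    return result


# Placeholder values; fields the helpers do not read are omitted.
project = "123456789012"
storage = {
    "type": "enabled",
    "buckets": {"us": {"project_number": project, "bucket_name": "example-new"}},
    "status": {
        "us": {"type": "pending",
               "effective_bucket": {"project_number": project, "bucket_name": "example-old"}},
        "eu": {"type": "not_configured", "effective_bucket": None},
    },
}
print(list(mismatched_regions(storage)))  # ['us']
```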

### Beta Google Managed Project Storage Control Params

- `BetaGoogleManagedProjectStorageControlParams = BetaGoogleManagedProjectStorageDisabledParams or BetaGoogleManagedProjectStorageEnabledParams`

  The customer-owned storage control. Leave it out to keep the control as it is. Send `cmek`, `storage`, or both.

  - `BetaGoogleManagedProjectStorageDisabledParams object`

    Turns the control off and removes every region's bucket.

    - `type: "disabled"`

  - `BetaGoogleManagedProjectStorageEnabledParams object`

    Turns the control on, or changes its buckets while it is on.

    - `type: "enabled"`

    - `buckets: optional map[BetaGoogleManagedProjectBucketReference]`

      The bucket to use in each region, keyed by region code, such as `us` or `eu`. An object with `project_number` and `bucket_name` sets that region's bucket, `null` removes it, and a region you leave out keeps its bucket. A bucket can serve only one region. While the control is on, at least one region must have a bucket.

      - `bucket_name: string`

        The bucket's Cloud Storage name.

      - `project_number: string`

        The number of the Google Cloud project that holds the bucket, in decimal.
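
Leaving a control out and sending `null` for a region have different effects, so the request body needs to preserve that distinction. The following minimal sketch builds the JSON body only and sends nothing; the helper `build_update_body` and the bucket name are hypothetical.

```python
import json
from typing import Optional


def build_update_body(cmek: Optional[dict] = None, storage: Optional[dict] = None) -> str:
    """Hypothetical helper: include only the controls that should change."""
    body = {}
    if cmek is not None:
        body["cmek"] = cmek
    if storage is not None:
        body["storage"] = storage
    if not body:
        raise ValueError("send cmek, storage, or both")
    return json.dumps(body)


# Turn storage off; `cmek` is left out of the body.
turn_off = build_update_body(storage={"type": "disabled"})
print(turn_off)  # {"storage": {"type": "disabled"}}

# Set the `us` bucket (placeholder name) and remove the `eu` bucket.
# Python's None is serialized as JSON null.
change = build_update_body(storage={
    "type": "enabled",
    "buckets": {
        "us": {"project_number": "123456789012", "bucket_name": "example-bucket"},
        "eu": None,
    },
})
```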

### Beta Google Managed Project Storage Disabled

- `BetaGoogleManagedProjectStorageDisabled object`

  The control is off and has no buckets.

  - `type: "disabled"`

    default: disabled

  - `retired_buckets: array of BetaGoogleManagedProjectRetiredBucket`

    Buckets that a region has retired, earliest `expires_at` first.

    - `bucket_name: string`

      The bucket's Cloud Storage name.

    - `expires_at: string`

      When this entry is removed, in RFC 3339 format.

      format: date-time

    - `project_number: string`

      The number of the Google Cloud project that holds the bucket, in decimal.

    - `region: string`

      The code of the region that retired the bucket.

### Beta Google Managed Project Storage Disabled Params

- `BetaGoogleManagedProjectStorageDisabledParams object`

  Turns the control off and removes every region's bucket.

  - `type: "disabled"`

### Beta Google Managed Project Storage Enabled

- `BetaGoogleManagedProjectStorageEnabled object`

  The control is on and has a bucket for at least one region.

  - `type: "enabled"`

    default: enabled

  - `buckets: map[BetaGoogleManagedProjectStorageBucket]`

    The bucket configured for each region, keyed by region code. A region with no bucket is left out.

    - `bucket_name: string`

      The bucket's Cloud Storage name.

    - `kms_key_name: string or null`

      The resource name of the Cloud KMS key that the bucket uses by default to encrypt objects. `null` until the region has confirmed the bucket, or when the bucket has no default key.

    - `location: string or null`

      The bucket's location, as Cloud Storage reports it. `null` until the region has confirmed the bucket.

    - `project_id: string or null`

      The ID of the project that holds the bucket. `null` until the region has confirmed the bucket.

    - `project_number: string`

      The number of the Google Cloud project that holds the bucket, in decimal.

  - `retired_buckets: array of BetaGoogleManagedProjectRetiredBucket`

    Buckets that a region has retired, earliest `expires_at` first.

    - `bucket_name: string`

      The bucket's Cloud Storage name.

    - `expires_at: string`

      When this entry is removed, in RFC 3339 format.

      format: date-time

    - `project_number: string`

      The number of the Google Cloud project that holds the bucket, in decimal.

    - `region: string`

      The code of the region that retired the bucket.

  - `status: map[BetaGoogleManagedProjectStorageRegionStatus]`

    Each region's status for the control, keyed by region code. A region that is not offered to your organization may have no entry, and Anthropic may add regions.

    - `BetaGoogleManagedProjectStorageRegionNotConfigured object`

      No bucket is set for this region.

      - `type: "not_configured"`

        default: not_configured

      - `effective_bucket: BetaGoogleManagedProjectEffectiveBucket or null`

        The bucket that the region applies now. While a replacement bucket is `pending` or `failed`, this is the previous bucket. `null` when the region applies no bucket.

        - `bucket_name: string`

          The bucket's Cloud Storage name.

        - `project_number: string`

          The number of the Google Cloud project that holds the bucket, in decimal.

    - `BetaGoogleManagedProjectStorageRegionPending object`

      The region is verifying the configured bucket.

      - `type: "pending"`

        default: pending

      - `effective_bucket: BetaGoogleManagedProjectEffectiveBucket or null`

        The bucket that the region applies now. While a replacement bucket is `pending` or `failed`, this is the previous bucket. `null` when the region applies no bucket.

      - `failed_checks: array of BetaGoogleManagedProjectStorageFailedCheck`

        The checks that the latest reported verification attempt failed. Empty when none has failed.

        - `check: "bucket_settings" or "deletion_policy" or "encryption" or 8 more`

          Which check failed, such as `label_mismatch` or `grant_mismatch`. Anthropic may add values.

          - `"bucket_settings"`

          - `"deletion_policy"`

          - `"encryption"`

          - `"grant_mismatch"`

          - `"kms_key_refused"`

          - `"label_mismatch"`

          - `"lifecycle_rules"`

          - `"location_mismatch"`

          - `"probe_failed"`

          - `"project_not_verified"`

          - `"versioning"`

        - `message: string`

          What failed and, where you can fix it, what to change.

        - `role: "ingest" or "maintenance" or "media_erasure" or 2 more or null`

          For a check on one of the accounts that Anthropic uses to reach the bucket, the kind of access that account has, such as `ingest`. `null` for any other check. Anthropic may add values.

          - `"ingest"`

          - `"maintenance"`

          - `"media_erasure"`

          - `"read"`

          - `"verify"`

    - `BetaGoogleManagedProjectStorageRegionActive object`

      The configured bucket passed verification, and the region applies it.

      - `type: "active"`

        default: active

      - `effective_bucket: BetaGoogleManagedProjectEffectiveBucket or null`

        The bucket that the region applies now. While a replacement bucket is `pending` or `failed`, this is the previous bucket. `null` when the region applies no bucket.

      - `failed_checks: array of BetaGoogleManagedProjectStorageFailedCheck`

        The checks that the latest reported daily verification failed. Empty when it passed.

        - `check: "bucket_settings" or "deletion_policy" or "encryption" or 8 more`

          Which check failed, such as `label_mismatch` or `grant_mismatch`. Anthropic may add values.

        - `message: string`

          What failed and, where you can fix it, what to change.

        - `role: "ingest" or "maintenance" or "media_erasure" or 2 more or null`

          For a check on one of the accounts that Anthropic uses to reach the bucket, the kind of access that account has, such as `ingest`. `null` for any other check. Anthropic may add values.

      - `validated_at: string`

        When the status last became `active`, in RFC 3339 format.

        format: date-time

    - `BetaGoogleManagedProjectStorageRegionFailed object`

      The region stopped retrying verification before the configured bucket passed. To restart verification, send a bucket for the region again; it can be the same bucket.

      - `type: "failed"`

        default: failed

      - `effective_bucket: BetaGoogleManagedProjectEffectiveBucket or null`

        The bucket that the region applies now. While a replacement bucket is `pending` or `failed`, this is the previous bucket. `null` when the region applies no bucket.

      - `failed_checks: array of BetaGoogleManagedProjectStorageFailedCheck`

        The checks that the last reported verification attempt failed.

        - `check: "bucket_settings" or "deletion_policy" or "encryption" or 8 more`

          Which check failed, such as `label_mismatch` or `grant_mismatch`. Anthropic may add values.

        - `message: string`

          What failed and, where you can fix it, what to change.

        - `role: "ingest" or "maintenance" or "media_erasure" or 2 more or null`

          For a check on one of the accounts that Anthropic uses to reach the bucket, the kind of access that account has, such as `ingest`. `null` for any other check. Anthropic may add values.

    - `BetaGoogleManagedProjectStorageRegionSuspended object`

      Anthropic has withdrawn or paused its approval of customer-owned storage for this project, so the region does not apply the control.

      - `type: "suspended"`

        default: suspended

      - `effective_bucket: BetaGoogleManagedProjectEffectiveBucket or null`

        The bucket that the region applies now. While a replacement bucket is `pending` or `failed`, this is the previous bucket. `null` when the region applies no bucket.
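
An `active` region can still report `failed_checks` from its daily verification, so `type` alone may not show every problem. This minimal sketch maps each region status to a suggested follow-up; the helper `next_step` and its labels are hypothetical and reflect one possible policy.

```python
def next_step(status: dict) -> str:
    """Hypothetical helper: suggest a follow-up for one region status."""
    kind = status["type"]
    if kind == "failed":
        return "fix_and_resend_bucket"  # Retries stopped; resending restarts them.
    if kind in ("pending", "active"):
        if status["failed_checks"]:
            return "fix_failed_checks"
        return "wait" if kind == "pending" else "none"
    if kind == "not_configured":
        return "none"
    # `suspended`, or a type this sketch does not recognize: flag it for a person.
    return "review"


# Placeholder values; fields the helper does not read are omitted.
statuses = {
    "us": {"type": "active",
           "failed_checks": [{"check": "versioning", "message": "example", "role": None}]},
    "eu": {"type": "pending", "failed_checks": []},
}
steps = {region: next_step(status) for region, status in statuses.items()}
print(steps)  # {'us': 'fix_failed_checks', 'eu': 'wait'}
```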

### Beta Google Managed Project Storage Enabled Params

- `BetaGoogleManagedProjectStorageEnabledParams object`

  Turns the control on, or changes its buckets while it is on.

  - `type: "enabled"`

  - `buckets: optional map[BetaGoogleManagedProjectBucketReference]`

    The bucket to use in each region, keyed by region code, such as `us` or `eu`. An object with `project_number` and `bucket_name` sets that region's bucket, `null` removes it, and a region you leave out keeps its bucket. A bucket can serve only one region. While the control is on, at least one region must have a bucket.

    - `bucket_name: string`

      The bucket's Cloud Storage name.

    - `project_number: string`

      The number of the Google Cloud project that holds the bucket, in decimal.
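
The merge rules for `buckets` can be modeled locally before you send a request. The following is a minimal sketch of those rules as described above, not the server's implementation. The function `apply_bucket_update`, the bucket names, and the project number are hypothetical.

```python
from typing import Optional


def apply_bucket_update(
    current: dict[str, dict[str, str]],
    update: dict[str, Optional[dict[str, str]]],
) -> dict[str, dict[str, str]]:
    """Hypothetical helper: predict the per-region buckets after an update."""
    result = dict(current)  # Regions left out of `update` keep their bucket.
    for region, ref in update.items():
        if ref is None:
            result.pop(region, None)  # null removes the region's bucket.
        else:
            result[region] = ref  # An object sets the region's bucket.

    if not result:
        raise ValueError("at least one region must have a bucket")

    # Cloud Storage bucket names are globally unique, so the name identifies the bucket.
    names = [ref["bucket_name"] for ref in result.values()]
    if len(names) != len(set(names)):
        raise ValueError("a bucket can serve only one region")
    return result


# Placeholder values: replace the `us` bucket and leave `eu` untouched.
current = {
    "us": {"project_number": "123456789012", "bucket_name": "example-us-old"},
    "eu": {"project_number": "123456789012", "bucket_name": "example-eu"},
}
params = {
    "type": "enabled",
    "buckets": {
        "us": {"project_number": "123456789012", "bucket_name": "example-us-new"},
    },
}
updated = apply_bucket_update(current, params["buckets"])
```

Because an omitted region and a `null` region mean different things, make sure your JSON serializer does not drop `null` values from the map.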

### Beta Google Managed Project Storage Failed Check

- `BetaGoogleManagedProjectStorageFailedCheck object`

  One check that a verification attempt failed.

  - `check: "bucket_settings" or "deletion_policy" or "encryption" or 8 more`

    Which check failed, such as `label_mismatch` or `grant_mismatch`. Anthropic may add values.

    - `"bucket_settings"`

    - `"deletion_policy"`

    - `"encryption"`

    - `"grant_mismatch"`

    - `"kms_key_refused"`

    - `"label_mismatch"`

    - `"lifecycle_rules"`

    - `"location_mismatch"`

    - `"probe_failed"`

    - `"project_not_verified"`

    - `"versioning"`

  - `message: string`

    What failed and, where you can fix it, what to change.

  - `role: "ingest" or "maintenance" or "media_erasure" or 2 more or null`

    For a check on one of the accounts that Anthropic uses to reach the bucket, the kind of access that account has, such as `ingest`. `null` for any other check. Anthropic may add values.

    - `"ingest"`

    - `"maintenance"`

    - `"media_erasure"`

    - `"read"`

    - `"verify"`
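
Because Anthropic may add `check` and `role` values, a client should report an unfamiliar value rather than reject it. One way to do that is sketched below. The function `describe_failed_check`, the output format, the sample message, and the pairing of `grant_mismatch` with `ingest` are assumptions for illustration.

```python
# The `check` values listed in this reference; the API may return others.
KNOWN_CHECKS = frozenset({
    "bucket_settings", "deletion_policy", "encryption", "grant_mismatch",
    "kms_key_refused", "label_mismatch", "lifecycle_rules",
    "location_mismatch", "probe_failed", "project_not_verified", "versioning",
})


def describe_failed_check(failed: dict) -> str:
    """Hypothetical helper: render one failed check as a single line."""
    check = failed["check"]
    # Flag an unknown value but keep it, so the message is still shown.
    label = check if check in KNOWN_CHECKS else f"{check} (unrecognized)"
    role = failed["role"]  # None when the check is not about an account.
    scope = f" [role: {role}]" if role is not None else ""
    return f"{label}{scope}: {failed['message']}"


# Placeholder input, not a real API response.
line = describe_failed_check(
    {"check": "grant_mismatch", "role": "ingest", "message": "example message"}
)
```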

### Beta Google Managed Project Storage Region Active

- `BetaGoogleManagedProjectStorageRegionActive object`

  The configured bucket passed verification, and the region applies it.

  - `type: "active"`

    default: active

  - `effective_bucket: BetaGoogleManagedProjectEffectiveBucket or null`

    The bucket that the region applies now. While a replacement bucket is `pending` or `failed`, this is the previous bucket. `null` when the region applies no bucket.

    - `bucket_name: string`

      The bucket's Cloud Storage name.

    - `project_number: string`

      The number of the Google Cloud project that holds the bucket, in decimal.

  - `failed_checks: array of BetaGoogleManagedProjectStorageFailedCheck`

    The checks that the latest reported daily verification failed. Empty when it passed.

    - `check: "bucket_settings" or "deletion_policy" or "encryption" or 8 more`

      Which check failed, such as `label_mismatch` or `grant_mismatch`. Anthropic may add values.

      - `"bucket_settings"`

      - `"deletion_policy"`

      - `"encryption"`

      - `"grant_mismatch"`

      - `"kms_key_refused"`

      - `"label_mismatch"`

      - `"lifecycle_rules"`

      - `"location_mismatch"`

      - `"probe_failed"`

      - `"project_not_verified"`

      - `"versioning"`

    - `message: string`

      What failed and, where you can fix it, what to change.

    - `role: "ingest" or "maintenance" or "media_erasure" or 2 more or null`

      For a check on one of the accounts that Anthropic uses to reach the bucket, the kind of access that account has, such as `ingest`. `null` for any other check. Anthropic may add values.

      - `"ingest"`

      - `"maintenance"`

      - `"media_erasure"`

      - `"read"`

      - `"verify"`

  - `validated_at: string`

    When the status last became `active`, in RFC 3339 format.

    format: date-time
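
An `active` region can still carry `failed_checks` from its latest daily verification, so the status alone does not tell you whether the bucket needs attention. The sketch below reads both fields; `summarize_active` and the sample values are hypothetical.

```python
from datetime import datetime


def summarize_active(region: dict) -> dict:
    """Hypothetical helper: extract the activation time and any failing checks."""
    stamp = region["validated_at"]
    # datetime.fromisoformat accepts a trailing "Z" only from Python 3.11 on.
    if stamp.endswith("Z"):
        stamp = stamp[:-1] + "+00:00"
    failing = [item["check"] for item in region["failed_checks"]]
    return {
        # When the status last became active, not when the last daily check ran.
        "active_since": datetime.fromisoformat(stamp),
        "failing": failing,
        "needs_attention": bool(failing),
    }


# Placeholder input, not a real API response.
summary = summarize_active({
    "type": "active",
    "effective_bucket": {"project_number": "123456789012", "bucket_name": "example-us"},
    "failed_checks": [{"check": "versioning", "role": None, "message": "example"}],
    "validated_at": "2026-09-15T08:30:00Z",
})
```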

### Beta Google Managed Project Storage Region Failed

- `BetaGoogleManagedProjectStorageRegionFailed object`

  The region stopped retrying verification before the configured bucket passed. To restart verification, set a bucket for the region again; it can be the same bucket.

  - `type: "failed"`

    default: failed

  - `effective_bucket: BetaGoogleManagedProjectEffectiveBucket or null`

    The bucket that the region applies now. While a replacement bucket is `pending` or `failed`, this is the previous bucket. `null` when the region applies no bucket.

    - `bucket_name: string`

      The bucket's Cloud Storage name.

    - `project_number: string`

      The number of the Google Cloud project that holds the bucket, in decimal.

  - `failed_checks: array of BetaGoogleManagedProjectStorageFailedCheck`

    The checks that the last reported verification attempt failed.

    - `check: "bucket_settings" or "deletion_policy" or "encryption" or 8 more`

      Which check failed, such as `label_mismatch` or `grant_mismatch`. Anthropic may add values.

      - `"bucket_settings"`

      - `"deletion_policy"`

      - `"encryption"`

      - `"grant_mismatch"`

      - `"kms_key_refused"`

      - `"label_mismatch"`

      - `"lifecycle_rules"`

      - `"location_mismatch"`

      - `"probe_failed"`

      - `"project_not_verified"`

      - `"versioning"`

    - `message: string`

      What failed and, where you can fix it, what to change.

    - `role: "ingest" or "maintenance" or "media_erasure" or 2 more or null`

      For a check on one of the accounts that Anthropic uses to reach the bucket, the kind of access that account has, such as `ingest`. `null` for any other check. Anthropic may add values.

      - `"ingest"`

      - `"maintenance"`

      - `"media_erasure"`

      - `"read"`

      - `"verify"`
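
A restart can be sketched as building a `BetaGoogleManagedProjectStorageEnabledParams` object that names only the failed regions. This assumes you resend buckets through that object and that you hold both the statuses and your intended buckets in maps keyed by region code; `restart_params` and the sample values are hypothetical.

```python
from typing import Optional


def restart_params(statuses: dict, intended: dict) -> Optional[dict]:
    """Hypothetical helper: build params that resend a bucket to each failed region."""
    # Assumption: both arguments are keyed by region code.
    # Use the intended bucket, not `effective_bucket`: after a failed
    # replacement, `effective_bucket` holds the previous bucket.
    buckets = {
        region: intended[region]
        for region, status in statuses.items()
        if status["type"] == "failed"
    }
    if not buckets:
        return None  # No region needs a restart.
    # Regions left out of `buckets` keep their current bucket.
    return {"type": "enabled", "buckets": buckets}


# Placeholder values; the statuses are trimmed to the one field this helper reads.
statuses = {"us": {"type": "failed"}, "eu": {"type": "active"}}
intended = {
    "us": {"project_number": "123456789012", "bucket_name": "example-us-new"},
    "eu": {"project_number": "123456789012", "bucket_name": "example-eu"},
}
params = restart_params(statuses, intended)
```

Fix whatever `failed_checks` reports before resending, or the new attempt is likely to fail the same checks.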

### Beta Google Managed Project Storage Region Not Configured

- `BetaGoogleManagedProjectStorageRegionNotConfigured object`

  No bucket is set for this region.

  - `type: "not_configured"`

    default: not_configured

  - `effective_bucket: BetaGoogleManagedProjectEffectiveBucket or null`

    The bucket that the region applies now. While a replacement bucket is `pending` or `failed`, this is the previous bucket. `null` when the region applies no bucket.

    - `bucket_name: string`

      The bucket's Cloud Storage name.

    - `project_number: string`

      The number of the Google Cloud project that holds the bucket, in decimal.

### Beta Google Managed Project Storage Region Pending

- `BetaGoogleManagedProjectStorageRegionPending object`

  The region is verifying the configured bucket.

  - `type: "pending"`

    default: pending

  - `effective_bucket: BetaGoogleManagedProjectEffectiveBucket or null`

    The bucket that the region applies now. While a replacement bucket is `pending` or `failed`, this is the previous bucket. `null` when the region applies no bucket.

    - `bucket_name: string`

      The bucket's Cloud Storage name.

    - `project_number: string`

      The number of the Google Cloud project that holds the bucket, in decimal.

  - `failed_checks: array of BetaGoogleManagedProjectStorageFailedCheck`

    The checks that the latest reported verification attempt failed. Empty when none has failed.

    - `check: "bucket_settings" or "deletion_policy" or "encryption" or 8 more`

      Which check failed, such as `label_mismatch` or `grant_mismatch`. Anthropic may add values.

      - `"bucket_settings"`

      - `"deletion_policy"`

      - `"encryption"`

      - `"grant_mismatch"`

      - `"kms_key_refused"`

      - `"label_mismatch"`

      - `"lifecycle_rules"`

      - `"location_mismatch"`

      - `"probe_failed"`

      - `"project_not_verified"`

      - `"versioning"`

    - `message: string`

      What failed and, where you can fix it, what to change.

    - `role: "ingest" or "maintenance" or "media_erasure" or 2 more or null`

      For a check on one of the accounts that Anthropic uses to reach the bucket, the kind of access that account has, such as `ingest`. `null` for any other check. Anthropic may add values.

      - `"ingest"`

      - `"maintenance"`

      - `"media_erasure"`

      - `"read"`

      - `"verify"`
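
A client that has just set a bucket might poll until the region leaves `pending`. The sketch below is one bounded polling loop; `wait_while_pending`, the `fetch_status` callback, the default interval, and the attempt limit are assumptions, not values this API recommends.

```python
import time
from typing import Callable


def wait_while_pending(
    fetch_status: Callable[[], dict],  # Hypothetical: returns one region's status.
    interval_s: float = 60.0,  # Assumed interval; tune for your use.
    max_attempts: int = 30,  # Assumed cap on fetches.
) -> dict:
    """Return the first non-pending status, or the last one fetched."""
    status = fetch_status()
    for _ in range(max_attempts - 1):
        if status["type"] != "pending":
            break
        time.sleep(interval_s)
        status = fetch_status()
    return status


# Canned responses stand in for real requests.
responses = iter([{"type": "pending"}, {"type": "pending"}, {"type": "active"}])
final = wait_while_pending(lambda: next(responses), interval_s=0)
```

The result can still be `pending` when the attempts run out, so check `type` before acting on it.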

### Beta Google Managed Project Storage Region Status

- `BetaGoogleManagedProjectStorageRegionStatus = BetaGoogleManagedProjectStorageRegionNotConfigured or BetaGoogleManagedProjectStorageRegionPending or BetaGoogleManagedProjectStorageRegionActive or 2 more`

  - `BetaGoogleManagedProjectStorageRegionNotConfigured object`

    No bucket is set for this region.

    - `type: "not_configured"`

      default: not_configured

    - `effective_bucket: BetaGoogleManagedProjectEffectiveBucket or null`

      The bucket that the region applies now. While a replacement bucket is `pending` or `failed`, this is the previous bucket. `null` when the region applies no bucket.

      - `bucket_name: string`

        The bucket's Cloud Storage name.

      - `project_number: string`

        The number of the Google Cloud project that holds the bucket, in decimal.

  - `BetaGoogleManagedProjectStorageRegionPending object`

    The region is verifying the configured bucket.

    - `type: "pending"`

      default: pending

    - `effective_bucket: BetaGoogleManagedProjectEffectiveBucket or null`

      The bucket that the region applies now. While a replacement bucket is `pending` or `failed`, this is the previous bucket. `null` when the region applies no bucket.

    - `failed_checks: array of BetaGoogleManagedProjectStorageFailedCheck`

      The checks that the latest reported verification attempt failed. Empty when none has failed.

      - `check: "bucket_settings" or "deletion_policy" or "encryption" or 8 more`

        Which check failed, such as `label_mismatch` or `grant_mismatch`. Anthropic may add values.

        - `"bucket_settings"`

        - `"deletion_policy"`

        - `"encryption"`

        - `"grant_mismatch"`

        - `"kms_key_refused"`

        - `"label_mismatch"`

        - `"lifecycle_rules"`

        - `"location_mismatch"`

        - `"probe_failed"`

        - `"project_not_verified"`

        - `"versioning"`

      - `message: string`

        What failed and, where you can fix it, what to change.

      - `role: "ingest" or "maintenance" or "media_erasure" or 2 more or null`

        For a check on one of the accounts that Anthropic uses to reach the bucket, the kind of access that account has, such as `ingest`. `null` for any other check. Anthropic may add values.

        - `"ingest"`

        - `"maintenance"`

        - `"media_erasure"`

        - `"read"`

        - `"verify"`

  - `BetaGoogleManagedProjectStorageRegionActive object`

    The configured bucket passed verification, and the region applies it.

    - `type: "active"`

      default: active

    - `effective_bucket: BetaGoogleManagedProjectEffectiveBucket or null`

      The bucket that the region applies now. While a replacement bucket is `pending` or `failed`, this is the previous bucket. `null` when the region applies no bucket.

    - `failed_checks: array of BetaGoogleManagedProjectStorageFailedCheck`

      The checks that the latest reported daily verification failed. Empty when it passed.

      - `check: "bucket_settings" or "deletion_policy" or "encryption" or 8 more`

        Which check failed, such as `label_mismatch` or `grant_mismatch`. Anthropic may add values.

      - `message: string`

        What failed and, where you can fix it, what to change.

      - `role: "ingest" or "maintenance" or "media_erasure" or 2 more or null`

        For a check on one of the accounts that Anthropic uses to reach the bucket, the kind of access that account has, such as `ingest`. `null` for any other check. Anthropic may add values.

    - `validated_at: string`

      When the status last became `active`, in RFC 3339 format.

      format: date-time

  - `BetaGoogleManagedProjectStorageRegionFailed object`

    The region stopped retrying verification before the configured bucket passed. To restart verification, set a bucket for the region again; it can be the same bucket.

    - `type: "failed"`

      default: failed

    - `effective_bucket: BetaGoogleManagedProjectEffectiveBucket or null`

      The bucket that the region applies now. While a replacement bucket is `pending` or `failed`, this is the previous bucket. `null` when the region applies no bucket.

    - `failed_checks: array of BetaGoogleManagedProjectStorageFailedCheck`

      The checks that the last reported verification attempt failed.

      - `check: "bucket_settings" or "deletion_policy" or "encryption" or 8 more`

        Which check failed, such as `label_mismatch` or `grant_mismatch`. Anthropic may add values.

      - `message: string`

        What failed and, where you can fix it, what to change.

      - `role: "ingest" or "maintenance" or "media_erasure" or 2 more or null`

        For a check on one of the accounts that Anthropic uses to reach the bucket, the kind of access that account has, such as `ingest`. `null` for any other check. Anthropic may add values.

  - `BetaGoogleManagedProjectStorageRegionSuspended object`

    Anthropic has withdrawn or paused its approval of customer-owned storage for this project, so the region does not apply the control.

    - `type: "suspended"`

      default: suspended

    - `effective_bucket: BetaGoogleManagedProjectEffectiveBucket or null`

      The bucket that the region applies now. While a replacement bucket is `pending` or `failed`, this is the previous bucket. `null` when the region applies no bucket.
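
The five variants share `type` and `effective_bucket`, but only `pending`, `active`, and `failed` list `failed_checks`, and only `active` lists `validated_at`. A minimal sketch that branches on `type` before reading those fields follows; `describe_region`, its output format, and the sample values are hypothetical.

```python
# Variants whose schema lists `failed_checks`.
TYPES_WITH_CHECKS = frozenset({"pending", "active", "failed"})


def describe_region(status: dict) -> str:
    """Hypothetical helper: summarize any region status variant in one line."""
    kind = status["type"]
    bucket = status["effective_bucket"]  # Listed on every variant; may be None.
    parts = [kind]
    if bucket is None:
        parts.append("applies no bucket")
    else:
        parts.append(f"applies {bucket['bucket_name']}")

    if kind in TYPES_WITH_CHECKS:
        names = [item["check"] for item in status["failed_checks"]]
        if names:
            parts.append("failed checks: " + ", ".join(names))
    if kind == "active":
        parts.append(f"active since {status['validated_at']}")
    return "; ".join(parts)


# Placeholder input: a replacement failed, so the previous bucket still applies.
text = describe_region({
    "type": "failed",
    "effective_bucket": {"project_number": "123456789012", "bucket_name": "example-us-old"},
    "failed_checks": [{"check": "label_mismatch", "role": None, "message": "example"}],
})
```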

### Beta Google Managed Project Storage Region Suspended

- `BetaGoogleManagedProjectStorageRegionSuspended object`

  Anthropic has withdrawn or paused its approval of customer-owned storage for this project, so the region does not apply the control.

  - `type: "suspended"`

    default: suspended

  - `effective_bucket: BetaGoogleManagedProjectEffectiveBucket or null`

    The bucket that the region applies now. While a replacement bucket is `pending` or `failed`, this is the previous bucket. `null` when the region applies no bucket.

    - `bucket_name: string`

      The bucket's Cloud Storage name.

    - `project_number: string`

      The number of the Google Cloud project that holds the bucket, in decimal.