---
title: Delete a Credential
url: https://platform.claude.com/docs/en/api/beta/vaults/credentials/delete
---

# Delete a Credential

**DELETE** `/v1/vaults/{vault_id}/credentials/{credential_id}`

Deletes a credential from a vault and returns a confirmation object containing the deleted credential's ID.

## Path parameters

- `vault_id: string`

  Identifier of the vault containing the credential.

- `credential_id: string`

  Unique identifier of the credential to delete.
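
Both path parameters are substituted directly into the request path, so an unset shell variable silently produces a malformed URL. The following is a minimal sketch of a guard against that. The `credential_path` helper is hypothetical, and it assumes both IDs are URL-safe and need no percent-encoding.

```bash
# Hypothetical helper: prints the request path for a vault ID and a credential ID.
# Assumption: both IDs are URL-safe, so no percent-encoding is applied.
credential_path() {
  # Refuse empty IDs instead of building a path with a missing segment.
  if [ -z "${1:-}" ] || [ -z "${2:-}" ]; then
    echo "usage: credential_path VAULT_ID CREDENTIAL_ID" >&2
    return 1
  fi
  printf '/v1/vaults/%s/credentials/%s\n' "$1" "$2"
}
```

For example, `credential_path "$VAULT_ID" "$CREDENTIAL_ID"` prints the path only when both variables are non-empty, and returns a non-zero status otherwise.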

## Headers

- `"anthropic-version": optional string`

  The version of the Claude API you want to use.

  See [versioning and version history](https://platform.claude.com/docs/en/api/versioning?sdk=http) for details.

- `"anthropic-beta": optional array of AnthropicBeta`

  This endpoint is in beta: although the header is typed as optional, requests must include `managed-agents-2026-04-01` in it.

  - `string`

  - `"computer-use-2024-10-22"`

  - `"computer-use-2025-01-24"`

  - `"output-128k-2025-02-19"`

  - `"mcp-client-2025-04-04"`

  - `"mcp-client-2025-11-20"`

  - `"dev-full-thinking-2025-05-14"`

  - `"interleaved-thinking-2025-05-14"`

  - `"code-execution-2025-05-22"`

  - `"context-1m-2025-08-07"`

  - `"context-management-2025-06-27"`

  - `"model-context-window-exceeded-2025-08-26"`

  - `"fast-mode-2026-02-01"`

  - `"output-300k-2026-03-24"`

  - `"user-profiles-2026-03-24"`

  - `"user-profiles-2026-08-18"`

  - `"user-profiles-2026-09-04"`

  - `"advisor-tool-2026-03-01"`

  - `"managed-agents-2026-04-01"`

  - `"dreaming-2026-04-21"`

  - `"thinking-token-count-2026-05-13"`

  - `"server-side-fallback-2026-06-01"`

  - `"server-side-fallback-2026-07-01"`

  - `"fallback-credit-2026-06-01"`

  - `"fallback-credit-2026-07-01"`

  - `"agent-memory-2026-07-22"`

  - `"mid-conversation-tool-changes-2026-07-01"`

  - `"compact-2026-01-12"`

  - `"computer-use-2025-11-24"`

  - `"mcp-tunnels-2026-06-22"`

  - `"structured-outputs-2025-11-13"`

  - `"task-budgets-2026-03-13"`

  - `"thinking-display-updates-2026-08-18"`

  - `"mid-conversation-output-config-2026-07-01"`

  - `"thinking-binding-controls-2026-08-01"`

  - `"mid-conversation-system-clear-at-2026-08-21"`

  - `"compact-2026-09-04"`

  - `"inline-tools-2026-09-15"`

  - `"mcp-client-2026-09-15"`

  - `"ce-plugins-2026-09-01"`

  - `"spend-limit-reads-2026-09-26"`

  - `"telemetry-destinations-2026-08-11"`

  - `"webhooks-2026-10-07"`

  - `"admin-user-sign-out-2026-10-08"`

  - `"message-threads-2026-08-12"`

  - `"analytics-usage-cost-2026-08-24"`

  - `"experimental-claude-tag-2026-10-21"`

  - `"admin-ip-allowlist-2026-10-22"`

  - `"ce-claude-code-managed-settings-2026-10-06"`

  - `"ce-connectors-2026-09-16"`

  - `"ce-project-tags-2026-10-09"`

  - `"efs-2026-10-01"`

  - `"google-managed-data-controls-2026-09-01"`

  - `"mcp-client-2026-11-21"`

  - `"platform-efs-attestation-2026-11-05"`

  - `"resumption-2026-10-08"`

  - `"thinking-display-titles-2026-12-01"`

  - `"user-profiles-billing-2026-10-01"`

- `"anthropic-workspace-id": optional string`

  Selects the Workspace for this request. The value is a Workspace ID (for example, `wrkspc_011CZkZaBF1tNoB5wlCeusgy`).

  Only needed when the credential that authenticates the request (not the vault credential being deleted) can act on more than one Workspace. If the authenticating credential belongs to a specific Workspace, the header can be omitted; if sent, it must match that Workspace.
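
These header rules can be sketched as a small function that always sends the required beta value and adds the Workspace header only when an ID is supplied. The `request_headers` helper is hypothetical, the version value is copied from the curl examples on this page, and authentication headers are left out because they differ by platform.

```bash
# Hypothetical helper: prints the Anthropic headers for this endpoint, one per line.
# Authentication headers are intentionally not included.
request_headers() {
  echo 'anthropic-version: 2026-10-21'
  # Required while the endpoint is in beta.
  echo 'anthropic-beta: managed-agents-2026-04-01'
  # Send the Workspace header only when a Workspace ID is passed as $1.
  if [ -n "${1:-}" ]; then
    echo "anthropic-workspace-id: $1"
  fi
}
```

With curl 7.55.0 or later, the output can be piped into a request with `-H @-`, which reads headers from standard input.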

## Returns

- `BetaManagedAgentsDeletedCredential object`

  Confirmation of a deleted credential.

  - `type: "vault_credential_deleted"`

  - `vault_credential_id: string`

    The unique ID of the deleted credential (`vcrd_...`).

  - `id: string`

    **Deprecated**: Use `vault_credential_id` instead; `id` always has the same value.

    The unique ID of the deleted credential (`vcrd_...`).
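
A client might confirm the `type` field and then read `vault_credential_id` rather than the deprecated `id`. This is a minimal sketch: both helper names are hypothetical, and the `sed` matching assumes a flat JSON object whose values are strings without escaped quotes.

```bash
# Hypothetical helper: prints the string value of key $1 in the JSON text $2.
# Assumption: flat object, string values, no escaped quotes.
json_field() {
  printf '%s\n' "$2" |
    sed -n "s/.*\"$1\"[[:space:]]*:[[:space:]]*\"\([^\"]*\)\".*/\1/p"
}

# Hypothetical helper: prints the deleted credential ID from a response body,
# or returns 1 if the body is not a deletion confirmation.
deleted_credential_id() {
  [ "$(json_field type "$1")" = "vault_credential_deleted" ] || return 1
  # Read the current field, not the deprecated `id` field.
  json_field vault_credential_id "$1"
}
```

If `jq` is available, `jq -r '.vault_credential_id'` reads the same field with a real JSON parser and is the more robust choice.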

## Example

```bash
# Requires VAULT_ID, CREDENTIAL_ID, and ANTHROPIC_API_KEY to be set.
curl "https://api.anthropic.com/v1/vaults/$VAULT_ID/credentials/$CREDENTIAL_ID" \
    -X DELETE \
    -H 'anthropic-version: 2026-10-21' \
    -H 'anthropic-beta: managed-agents-2026-04-01' \
    -H "Authorization: Bearer $ANTHROPIC_API_KEY"
```

### Response (200)

```json
{
  "id": "vcrd_011CZkZEMt8gZan2iYPQfSkw",
  "type": "vault_credential_deleted",
  "vault_credential_id": "vcrd_011CZkZEMt8gZan2iYPQfSkw"
}
```
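
By default, curl exits with status 0 even when the server answers with an HTTP error, so a script should inspect the status code itself. One possible approach is sketched here. The `delete_credential` helper is hypothetical, and it assumes that any status other than 200 means the deletion was not confirmed.

```bash
# Hypothetical helper: deletes credential $2 from vault $1.
# Assumption: only HTTP 200 counts as success.
delete_credential() {
  # Discard the body and capture only the HTTP status code.
  http_code=$(curl -sS -o /dev/null -w '%{http_code}' \
    "https://api.anthropic.com/v1/vaults/$1/credentials/$2" \
    -X DELETE \
    -H 'anthropic-version: 2026-10-21' \
    -H 'anthropic-beta: managed-agents-2026-04-01' \
    -H "Authorization: Bearer $ANTHROPIC_API_KEY") || return 1

  if [ "$http_code" = "200" ]; then
    echo "deleted $2"
  else
    echo "delete failed: HTTP $http_code" >&2
    return 1
  fi
}
```

Call it as `delete_credential "$VAULT_ID" "$CREDENTIAL_ID"`; the return status is non-zero for both transport failures and unexpected HTTP statuses.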

## Example (Claude Platform on AWS)

```bash
# Signs the request with AWS Signature Version 4 (--aws-sigv4 requires curl 7.75.0 or later).
curl "https://aws-external-anthropic.$AWS_REGION.api.aws/v1/vaults/$VAULT_ID/credentials/$CREDENTIAL_ID" \
    -X DELETE \
    -H 'anthropic-version: 2026-10-21' \
    -H 'anthropic-beta: managed-agents-2026-04-01' \
    --aws-sigv4 "aws:amz:$AWS_REGION:aws-external-anthropic" \
    --user "$AWS_ACCESS_KEY_ID:$AWS_SECRET_ACCESS_KEY" \
    -H "x-amz-security-token: $AWS_SESSION_TOKEN" \
    -H "anthropic-workspace-id: $ANTHROPIC_AWS_WORKSPACE_ID"
```
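
AWS issues a session token only with temporary security credentials. A script that runs with either temporary or long-term keys could therefore send `x-amz-security-token` conditionally, as in this sketch. The `delete_credential_aws` helper is hypothetical, and it assumes the endpoint accepts long-term access keys without a session token.

```bash
# Hypothetical helper: deletes credential $2 from vault $1 on Claude Platform on AWS.
# Assumption: long-term access keys are accepted without a session token.
delete_credential_aws() {
  url="https://aws-external-anthropic.$AWS_REGION.api.aws/v1/vaults/$1/credentials/$2"

  # Collect the curl arguments in the positional parameters.
  set -- -X DELETE \
    -H 'anthropic-version: 2026-10-21' \
    -H 'anthropic-beta: managed-agents-2026-04-01' \
    --aws-sigv4 "aws:amz:$AWS_REGION:aws-external-anthropic" \
    --user "$AWS_ACCESS_KEY_ID:$AWS_SECRET_ACCESS_KEY" \
    -H "anthropic-workspace-id: $ANTHROPIC_AWS_WORKSPACE_ID"

  # Add the session token header only when a token is set.
  if [ -n "${AWS_SESSION_TOKEN:-}" ]; then
    set -- "$@" -H "x-amz-security-token: $AWS_SESSION_TOKEN"
  fi

  curl "$url" "$@"
}
```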

## Example (Google Cloud, Anthropic managed)

```bash
# Authenticates with an access token from gcloud Application Default Credentials.
curl "https://claude.googleapis.com/v1/projects/$ANTHROPIC_GOOGLE_CLOUD_PROJECT/locations/global/workspaces/$ANTHROPIC_GOOGLE_CLOUD_WORKSPACE_ID/invoke/v1/vaults/$VAULT_ID/credentials/$CREDENTIAL_ID" \
    -X DELETE \
    -H 'anthropic-version: 2026-10-21' \
    -H 'anthropic-beta: managed-agents-2026-04-01' \
    -H "Authorization: Bearer $(gcloud auth application-default print-access-token)"
```