---
title: Delete a Memory (Amazon Bedrock)
url: https://platform.claude.com/docs/en/api/beta/bedrock/memory_stores/memories/delete
---

# Delete a Memory (Amazon Bedrock)

**DELETE** `/anthropic/v1/memory_stores/{memory_store_id}/memories/{memory_id}`

Deletes a memory from a memory store, optionally only if its content hash still matches an expected value.

## Path parameters

- `memory_store_id: string`

  The ID of the memory store that holds the memory (`memstore_...`).

- `memory_id: string`

  The ID of the memory to delete (`mem_...`).

## Query parameters

- `expected_content_sha256: optional string`

  Delete the memory only if its current `content_sha256` equals this value, given as 64 lowercase hexadecimal characters. Omit it to delete unconditionally. If the hashes differ, the request fails with HTTP status 409 and nothing is deleted.
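
The path and query parameters combine into a single request URL. This is a minimal sketch that reuses the host from this page's curl example. The function name `delete_memory_url` and its argument order are hypothetical, and the client-side format check is an assumption added for illustration, not something the API requires of callers.

```bash
# Hypothetical helper: print the URL for deleting a memory.
# Usage: delete_memory_url REGION STORE_ID MEMORY_ID [EXPECTED_SHA256]
delete_memory_url() {
  local region="$1" store_id="$2" memory_id="$3"
  local url="https://bedrock.$region.amazonaws.com/anthropic/v1/memory_stores/$store_id/memories/$memory_id"

  # No fourth argument: unconditional delete, so no query string.
  if [ "$#" -lt 4 ]; then
    printf '%s\n' "$url"
    return 0
  fi

  # Assumption: reject anything other than 64 lowercase hex characters locally.
  if ! printf '%s\n' "$4" | LC_ALL=C grep -Eqx '[0-9a-f]{64}'; then
    echo "expected_content_sha256 must be 64 lowercase hex characters" >&2
    return 1
  fi

  printf '%s?expected_content_sha256=%s\n' "$url" "$4"
}
```

The helper checks the argument count rather than testing for an empty string. That way, passing an empty quoted variable as the hash fails instead of silently turning a conditional delete into an unconditional one.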

## Headers

- `"anthropic-version": optional string`

  The version of the Claude API you want to use.

  Read more about [versioning and our version history](https://platform.claude.com/docs/en/api/versioning?sdk=http).

- `"anthropic-beta": optional array of AnthropicBeta`

  Although the header is typed as optional, this endpoint is in beta, so requests must include `managed-agents-2026-04-01` in it.

  - `string`

  - `"computer-use-2024-10-22"`

  - `"computer-use-2025-01-24"`

  - `"output-128k-2025-02-19"`

  - `"mcp-client-2025-04-04"`

  - `"mcp-client-2025-11-20"`

  - `"dev-full-thinking-2025-05-14"`

  - `"interleaved-thinking-2025-05-14"`

  - `"code-execution-2025-05-22"`

  - `"context-1m-2025-08-07"`

  - `"context-management-2025-06-27"`

  - `"model-context-window-exceeded-2025-08-26"`

  - `"fast-mode-2026-02-01"`

  - `"output-300k-2026-03-24"`

  - `"user-profiles-2026-03-24"`

  - `"user-profiles-2026-08-18"`

  - `"user-profiles-2026-09-04"`

  - `"advisor-tool-2026-03-01"`

  - `"managed-agents-2026-04-01"`

  - `"dreaming-2026-04-21"`

  - `"thinking-token-count-2026-05-13"`

  - `"server-side-fallback-2026-06-01"`

  - `"server-side-fallback-2026-07-01"`

  - `"fallback-credit-2026-06-01"`

  - `"fallback-credit-2026-07-01"`

  - `"agent-memory-2026-07-22"`

  - `"mid-conversation-tool-changes-2026-07-01"`

  - `"compact-2026-01-12"`

  - `"computer-use-2025-11-24"`

  - `"mcp-tunnels-2026-06-22"`

  - `"structured-outputs-2025-11-13"`

  - `"task-budgets-2026-03-13"`

  - `"thinking-display-updates-2026-08-18"`

  - `"mid-conversation-output-config-2026-07-01"`

  - `"thinking-binding-controls-2026-08-01"`

  - `"mid-conversation-system-clear-at-2026-08-21"`

  - `"compact-2026-09-04"`

  - `"inline-tools-2026-09-15"`

  - `"mcp-client-2026-09-15"`

  - `"ce-plugins-2026-09-01"`

  - `"spend-limit-reads-2026-09-26"`

  - `"telemetry-destinations-2026-08-11"`

  - `"webhooks-2026-10-07"`

  - `"admin-user-sign-out-2026-10-08"`

  - `"message-threads-2026-08-12"`

  - `"analytics-usage-cost-2026-08-24"`

  - `"experimental-claude-tag-2026-10-21"`

  - `"admin-ip-allowlist-2026-10-22"`

  - `"ce-claude-code-managed-settings-2026-10-06"`

  - `"ce-connectors-2026-09-16"`

  - `"ce-project-tags-2026-10-09"`

  - `"efs-2026-10-01"`

  - `"google-managed-data-controls-2026-09-01"`

  - `"mcp-client-2026-11-21"`

  - `"platform-efs-attestation-2026-11-05"`

  - `"resumption-2026-10-08"`

  - `"thinking-display-titles-2026-12-01"`

  - `"user-profiles-billing-2026-10-01"`
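
Because `anthropic-beta` is an array that must contain `managed-agents-2026-04-01`, one way to build it is to start from the required value and append any others. This sketch assumes that multiple values are sent as a single comma-separated header. The function name `beta_header` is hypothetical, and the extra value in the second call only illustrates the format.

```bash
# Hypothetical helper: print an anthropic-beta header line that always
# includes the value this endpoint requires.
beta_header() {
  local value="managed-agents-2026-04-01"
  local name
  for name in "$@"; do
    case ",$value," in
      *",$name,"*) ;;              # Already present, so skip the duplicate.
      *) value="$value,$name" ;;   # Assumption: values are comma-separated.
    esac
  done
  printf 'anthropic-beta: %s\n' "$value"
}

beta_header
# anthropic-beta: managed-agents-2026-04-01

beta_header context-management-2025-06-27
# anthropic-beta: managed-agents-2026-04-01,context-management-2025-06-27
```

The output can be passed to curl as `-H "$(beta_header)"`.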

## Returns

- `BetaManagedAgentsDeletedMemory object`

  The confirmation returned by [Delete a Memory](https://platform.claude.com/docs/en/api/beta/memory_stores/memories/delete?sdk=http).

  Deleting a memory doesn't delete its versions. [List Memory Versions](https://platform.claude.com/docs/en/api/beta/memory_stores/memory_versions/list?sdk=http) returns them while they are retained: each version is kept for at least the version retention period after it was written, unless the store itself is deleted.

  See the [memory guide](https://platform.claude.com/docs/en/managed-agents/memory?sdk=http#audit-memory-changes) to learn more about how long versions are kept.

  - `type: "memory_deleted"`

  - `memory_id: string`

    ID of the deleted memory (a `mem_...` value).

  - `id: string`

    **Deprecated**: Use `memory_id` instead.

    ID of the deleted memory (a `mem_...` value).
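
A caller can confirm the deletion by checking `type` and then reading `memory_id` rather than the deprecated `id`. The sketch below assumes a flat response object whose string values contain no escaped quotes. The helper names `json_string_field` and `deleted_memory_id` and the sample ID `mem_example` are hypothetical.

```bash
# Hypothetical helper: print a string field from a flat JSON object.
# Assumption: the value contains no escaped quotes. This is not a full JSON parser.
json_string_field() {
  printf '%s\n' "$1" | sed -n "s/.*\"$2\"[[:space:]]*:[[:space:]]*\"\([^\"]*\)\".*/\1/p"
}

# Hypothetical helper: print the deleted memory's ID, or fail if the body
# is not a memory_deleted confirmation.
deleted_memory_id() {
  [ "$(json_string_field "$1" type)" = "memory_deleted" ] || return 1
  json_string_field "$1" memory_id
}

# Sample body with a hypothetical ID.
response='{"id": "mem_example", "memory_id": "mem_example", "type": "memory_deleted"}'
deleted_memory_id "$response"
# mem_example
```

The `sed` pattern keeps the sketch free of dependencies; a real JSON parser such as `jq` is the safer choice for production scripts.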

## Example

```bash
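# Delete the memory unconditionally, signing the request with AWS SigV4.
# The x-amz-security-token header is needed only for temporary AWS credentials.
curl "https://bedrock.$AWS_REGION.amazonaws.com/anthropic/v1/memory_stores/$MEMORY_STORE_ID/memories/$MEMORY_ID" \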
    -X DELETE \
    -H 'anthropic-version: 2026-10-21' \
    -H 'anthropic-beta: managed-agents-2026-04-01' \
    --aws-sigv4 "aws:amz:$AWS_REGION:bedrock" \
    --user "$AWS_ACCESS_KEY_ID:$AWS_SECRET_ACCESS_KEY" \
    -H "x-amz-security-token: $AWS_SESSION_TOKEN"
```

### Response (200)

```json
{
  "id": "id",
  "memory_id": "memory_id",
  "type": "memory_deleted"
}
```
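
The request above deletes unconditionally. A conditional delete adds `expected_content_sha256` and branches on the HTTP status, as in this minimal sketch. It reuses the host, headers, and AWS environment variables from the curl example. The function name `delete_memory_if_unchanged` and its return codes are hypothetical, and it assumes that a 409 response indicates a hash mismatch.

```bash
# Hypothetical helper: delete a memory only if its content hash still matches.
# Usage: delete_memory_if_unchanged STORE_ID MEMORY_ID EXPECTED_SHA256
# Returns 0 when deleted, 2 on HTTP 409, and 1 on any other failure.
delete_memory_if_unchanged() {
  local store_id="$1" memory_id="$2" expected_sha="$3"
  local http_status

  # Discard the body and capture only the HTTP status code.
  http_status=$(curl "https://bedrock.$AWS_REGION.amazonaws.com/anthropic/v1/memory_stores/$store_id/memories/$memory_id?expected_content_sha256=$expected_sha" \
      -X DELETE \
      -sS -o /dev/null -w '%{http_code}' \
      -H 'anthropic-version: 2026-10-21' \
      -H 'anthropic-beta: managed-agents-2026-04-01' \
      --aws-sigv4 "aws:amz:$AWS_REGION:bedrock" \
      --user "$AWS_ACCESS_KEY_ID:$AWS_SECRET_ACCESS_KEY" \
      -H "x-amz-security-token: $AWS_SESSION_TOKEN") || return 1

  case "$http_status" in
    200)
      echo "deleted $memory_id"
      ;;
    409)
      # Assumption: 409 means the stored hash differs, so nothing was deleted.
      echo "$memory_id has changed; nothing was deleted" >&2
      return 2
      ;;
    *)
      echo "unexpected HTTP status $http_status" >&2
      return 1
      ;;
  esac
}
```

A distinct return code for 409 lets the caller re-read the memory and decide whether the deletion still makes sense, instead of retrying with the same stale hash.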