---
title: Delete a Memory
url: https://platform.claude.com/docs/en/api/beta/memory_stores/memories/delete
---

# Delete a Memory

See the [Amazon Bedrock version](/docs/en/api/http/beta/bedrock/memory_stores/memories/delete.md) of this page.

**DELETE** `/v1/memory_stores/{memory_store_id}/memories/{memory_id}`

Deletes a memory from a memory store.

## Path parameters

- `memory_store_id: string`

  The ID of the memory store that holds the memory (`memstore_...`).

- `memory_id: string`

  The ID of the memory to delete (`mem_...`).

## Query parameters

- `expected_content_sha256: optional string`

  Delete the memory only if its current `content_sha256` equals this value. The value must be 64 lowercase hexadecimal characters. Omit the parameter to delete unconditionally.

  If the hashes differ, the request fails with HTTP status 409 and nothing is deleted.
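
The path and query parameters can be combined into a request URL as in this minimal sketch. The `memory_delete_url` helper is hypothetical, not part of the API, and it assumes the `api.anthropic.com` host. It checks only the format of the hash; the comparison against the stored value happens on the server.

```bash
# Hypothetical helper: print the delete URL.
# Usage: memory_delete_url STORE_ID MEMORY_ID [EXPECTED_SHA256]
memory_delete_url() {
  url="https://api.anthropic.com/v1/memory_stores/$1/memories/$2"
  if [ "$#" -ge 3 ]; then
    # Reject any character that is not a lowercase hexadecimal digit.
    case "$3" in
      *[!0123456789abcdef]*)
        echo "hash must be lowercase hexadecimal" >&2
        return 1
        ;;
    esac
    # Reject any length other than 64, including an empty string.
    if [ "${#3}" -ne 64 ]; then
      echo "hash must be 64 characters long" >&2
      return 1
    fi
    url="${url}?expected_content_sha256=$3"
  fi
  printf '%s\n' "$url"
}
```

The helper branches on the argument count instead of testing for a non-empty hash, so a quoted empty variable produces an error instead of an unconditional delete URL.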

## Headers

- `"anthropic-version": optional string`

  The version of the Claude API you want to use.

  Read more in the [versioning guide and version history](https://platform.claude.com/docs/en/api/versioning?sdk=http).

- `"anthropic-beta": optional array of AnthropicBeta`

  This endpoint is in beta: requests must send `agent-memory-2026-07-22` or `managed-agents-2026-04-01` in this header.

  - `string`

  - `"computer-use-2024-10-22"`

  - `"computer-use-2025-01-24"`

  - `"output-128k-2025-02-19"`

  - `"mcp-client-2025-04-04"`

  - `"mcp-client-2025-11-20"`

  - `"dev-full-thinking-2025-05-14"`

  - `"interleaved-thinking-2025-05-14"`

  - `"code-execution-2025-05-22"`

  - `"context-1m-2025-08-07"`

  - `"context-management-2025-06-27"`

  - `"model-context-window-exceeded-2025-08-26"`

  - `"fast-mode-2026-02-01"`

  - `"output-300k-2026-03-24"`

  - `"user-profiles-2026-03-24"`

  - `"user-profiles-2026-08-18"`

  - `"user-profiles-2026-09-04"`

  - `"advisor-tool-2026-03-01"`

  - `"managed-agents-2026-04-01"`

  - `"dreaming-2026-04-21"`

  - `"thinking-token-count-2026-05-13"`

  - `"server-side-fallback-2026-06-01"`

  - `"server-side-fallback-2026-07-01"`

  - `"fallback-credit-2026-06-01"`

  - `"fallback-credit-2026-07-01"`

  - `"agent-memory-2026-07-22"`

  - `"mid-conversation-tool-changes-2026-07-01"`

  - `"compact-2026-01-12"`

  - `"computer-use-2025-11-24"`

  - `"mcp-tunnels-2026-06-22"`

  - `"structured-outputs-2025-11-13"`

  - `"task-budgets-2026-03-13"`

  - `"thinking-display-updates-2026-08-18"`

  - `"mid-conversation-output-config-2026-07-01"`

  - `"thinking-binding-controls-2026-08-01"`

  - `"mid-conversation-system-clear-at-2026-08-21"`

  - `"compact-2026-09-04"`

  - `"inline-tools-2026-09-15"`

  - `"mcp-client-2026-09-15"`

  - `"ce-plugins-2026-09-01"`

  - `"spend-limit-reads-2026-09-26"`

  - `"telemetry-destinations-2026-08-11"`

  - `"webhooks-2026-10-07"`

  - `"admin-user-sign-out-2026-10-08"`

  - `"message-threads-2026-08-12"`

  - `"analytics-usage-cost-2026-08-24"`

  - `"experimental-claude-tag-2026-10-21"`

  - `"admin-ip-allowlist-2026-10-22"`

  - `"ce-claude-code-managed-settings-2026-10-06"`

  - `"ce-connectors-2026-09-16"`

  - `"ce-project-tags-2026-10-09"`

  - `"efs-2026-10-01"`

  - `"google-managed-data-controls-2026-09-01"`

  - `"mcp-client-2026-11-21"`

  - `"platform-efs-attestation-2026-11-05"`

  - `"resumption-2026-10-08"`

  - `"thinking-display-titles-2026-12-01"`

  - `"user-profiles-billing-2026-10-01"`

- `"anthropic-workspace-id": optional string`

  Optional header to select the Workspace for this request. The value is a Workspace ID (for example, `wrkspc_011CZkZaBF1tNoB5wlCeusgy`).

  Needed only for credentials that can act on more than one Workspace. A credential that belongs to a specific Workspace may omit this header; if the header is sent, its value must match that Workspace.
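
The header rules above can be sketched as a small function that refuses to continue without one of the two required beta names and adds the Workspace header only when one is given. The `memory_headers` name is hypothetical, the version string is the one used in this page's examples, and the sketch assumes that several beta names are sent as one comma-separated value with no spaces.

```bash
# Hypothetical helper: print one request header per line.
# Usage: memory_headers BETA_NAMES [WORKSPACE_ID]
memory_headers() {
  # Assumption: beta names are comma-separated with no spaces.
  # Wrapping the list in commas makes the match apply to whole names only.
  case ",$1," in
    *,agent-memory-2026-07-22,* | *,managed-agents-2026-04-01,*) ;;
    *)
      echo "missing a required beta name" >&2
      return 1
      ;;
  esac
  printf 'anthropic-version: 2026-10-21\n'
  printf 'anthropic-beta: %s\n' "$1"
  # Send the Workspace header only when a Workspace ID was supplied.
  if [ -n "${2:-}" ]; then
    printf 'anthropic-workspace-id: %s\n' "$2"
  fi
}
```

The output can be written to a file and passed to curl with `-H @headers.txt` (a hypothetical file name; the `@file` form needs curl 7.55.0 or later). Authentication is left out because it differs by platform.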

## Returns

- `BetaManagedAgentsDeletedMemory object`

  The confirmation that [Delete a Memory](https://platform.claude.com/docs/en/api/beta/memory_stores/memories/delete?sdk=http) returns.

  Deleting a memory doesn't delete its versions. [List Memory Versions](https://platform.claude.com/docs/en/api/beta/memory_stores/memory_versions/list?sdk=http) continues to return them while they are retained. Each version is kept for at least the version retention period after it was written, unless the memory store itself is deleted.

  See the [memory guide](https://platform.claude.com/docs/en/managed-agents/memory?sdk=http#audit-memory-changes) to learn more about how long versions are kept.

  - `type: "memory_deleted"`

  - `memory_id: string`

    ID of the deleted memory (a `mem_...` value).

  - `id: string`

    **Deprecated**: Use `memory_id` instead.

    ID of the deleted memory (a `mem_...` value).
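
A client can check this object by confirming `type` and reading `memory_id` instead of the deprecated `id`. In this minimal sketch, `json_field` and `confirm_deleted` are hypothetical helpers, and the `sed` extraction assumes a flat object whose string values contain no escaped quotes.

```bash
# Hypothetical helper: print the string value of key $2 in the JSON object $1.
# Assumption: the object is flat and its values contain no escaped quotes.
json_field() {
  printf '%s' "$1" | tr -d '\n' |
    sed -n "s/.*\"$2\"[[:space:]]*:[[:space:]]*\"\([^\"]*\)\".*/\1/p"
}

# Hypothetical helper: succeed only if body $1 confirms deletion of memory $2.
confirm_deleted() {
  [ "$(json_field "$1" type)" = "memory_deleted" ] &&
    [ "$(json_field "$1" memory_id)" = "$2" ]
}
```

Using `sed` keeps the sketch free of extra dependencies; a real JSON parser such as `jq` is the safer choice for anything more complex than this response.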

## Example

```bash
# Unconditional delete: no expected_content_sha256 is sent.
curl "https://api.anthropic.com/v1/memory_stores/$MEMORY_STORE_ID/memories/$MEMORY_ID" \
    -X DELETE \
    -H 'anthropic-version: 2026-10-21' \
    -H 'anthropic-beta: agent-memory-2026-07-22' \
    -H "Authorization: Bearer $ANTHROPIC_API_KEY"
```

### Response (200)

```json
{
  "id": "id",
  "memory_id": "memory_id",
  "type": "memory_deleted"
}
```
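
A conditional delete is the same request with `expected_content_sha256` added, plus a branch on the HTTP status. In this minimal sketch, the `delete_if_unchanged` name, its messages, and its exit codes are hypothetical. It assumes the hash comes from an earlier read of the memory and treats any 409 as a hash mismatch.

```bash
# Hypothetical helper.
# Usage: delete_if_unchanged STORE_ID MEMORY_ID EXPECTED_SHA256
delete_if_unchanged() {
  # Discard the response body and capture only the HTTP status code.
  http_code=$(curl -sS -o /dev/null -w '%{http_code}' \
      "https://api.anthropic.com/v1/memory_stores/$1/memories/$2?expected_content_sha256=$3" \
      -X DELETE \
      -H 'anthropic-version: 2026-10-21' \
      -H 'anthropic-beta: agent-memory-2026-07-22' \
      -H "Authorization: Bearer $ANTHROPIC_API_KEY") || return 1
  case "$http_code" in
    200)
      echo "deleted"
      ;;
    409)
      # Assumption: a 409 here means the hashes differ, so nothing was deleted.
      echo "changed"
      return 2
      ;;
    *)
      echo "unexpected status $http_code" >&2
      return 1
      ;;
  esac
}
```

A separate exit code for the 409 case lets the caller re-read the memory and decide again, since retrying with the same hash would fail the same way unless the content changes back.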

## Example (Claude Platform on AWS)

```bash
# Signs the request with AWS Signature Version 4 (--aws-sigv4 needs curl 7.75.0 or later).
curl "https://aws-external-anthropic.$AWS_REGION.api.aws/v1/memory_stores/$MEMORY_STORE_ID/memories/$MEMORY_ID" \
    -X DELETE \
    -H 'anthropic-version: 2026-10-21' \
    -H 'anthropic-beta: agent-memory-2026-07-22' \
    --aws-sigv4 "aws:amz:$AWS_REGION:aws-external-anthropic" \
    --user "$AWS_ACCESS_KEY_ID:$AWS_SECRET_ACCESS_KEY" \
    -H "x-amz-security-token: $AWS_SESSION_TOKEN" \
    -H "anthropic-workspace-id: $ANTHROPIC_AWS_WORKSPACE_ID"
```
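
AWS issues a session token only with temporary credentials, so a reusable script may want to send `x-amz-security-token` only when one exists. The `aws_delete_memory` wrapper in this sketch is hypothetical, and it assumes the endpoint also accepts long-term access keys, which this page does not state.

```bash
# Hypothetical helper.
# Usage: aws_delete_memory STORE_ID MEMORY_ID
aws_delete_memory() {
  url="https://aws-external-anthropic.$AWS_REGION.api.aws/v1/memory_stores/$1/memories/$2"
  # Reuse the positional parameters as the curl argument list.
  set -- "$url" \
      -X DELETE \
      -H 'anthropic-version: 2026-10-21' \
      -H 'anthropic-beta: agent-memory-2026-07-22' \
      --aws-sigv4 "aws:amz:$AWS_REGION:aws-external-anthropic" \
      --user "$AWS_ACCESS_KEY_ID:$AWS_SECRET_ACCESS_KEY" \
      -H "anthropic-workspace-id: $ANTHROPIC_AWS_WORKSPACE_ID"
  # Assumption: requests without a token (long-term keys) are accepted.
  if [ -n "${AWS_SESSION_TOKEN:-}" ]; then
    set -- "$@" -H "x-amz-security-token: $AWS_SESSION_TOKEN"
  fi
  curl "$@"
}
```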

## Example (Google Cloud, Anthropic managed)

```bash
# Authenticates with an access token from Application Default Credentials.
curl "https://claude.googleapis.com/v1/projects/$ANTHROPIC_GOOGLE_CLOUD_PROJECT/locations/global/workspaces/$ANTHROPIC_GOOGLE_CLOUD_WORKSPACE_ID/invoke/v1/memory_stores/$MEMORY_STORE_ID/memories/$MEMORY_ID" \
    -X DELETE \
    -H 'anthropic-version: 2026-10-21' \
    -H 'anthropic-beta: agent-memory-2026-07-22' \
    -H "Authorization: Bearer $(gcloud auth application-default print-access-token)"
```