---
title: Delete a Memory Store (Amazon Bedrock)
url: https://platform.claude.com/docs/en/api/beta/bedrock/memory_stores/delete
---

# Delete a Memory Store (Amazon Bedrock)

**DELETE** `/anthropic/v1/memory_stores/{memory_store_id}`

Deletes the memory store identified by `memory_store_id`.

## Path parameters

- `memory_store_id: string`

  The ID of the memory store to delete (`memstore_...`). Deleting a store can't be undone, and no other store can take its ID.
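Because deletion can't be undone, it may be worth checking the ID before building the request path. This is a minimal sketch: `memory_store_path` is a hypothetical helper, `memstore_example` is a made-up ID, and the check assumes only the `memstore_` prefix documented for this parameter.

```bash
# Hypothetical helper: print the request path for a store ID,
# or fail if the ID lacks the memstore_ prefix.
memory_store_path() {
  case $1 in
    # Assumption: the prefix plus at least one character is enough for a sanity check.
    memstore_?*) printf '/anthropic/v1/memory_stores/%s\n' "$1" ;;
    *)
      echo "not a memory store ID: '$1'" >&2
      return 1
      ;;
  esac
}

# memstore_example is a made-up ID.
memory_store_path memstore_example
# prints /anthropic/v1/memory_stores/memstore_example
```

The check catches an empty variable or an ID for a different resource type. It can't tell whether the store exists or is the one you meant to delete.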

## Headers

- `"anthropic-version": optional string`

  The version of the Claude API you want to use.

  Read more about [versioning and our version history](https://platform.claude.com/docs/en/api/versioning?sdk=http).

- `"anthropic-beta": optional array of AnthropicBeta`

  This endpoint is in beta: although the header is typed as optional, requests must include `managed-agents-2026-04-01` in it.

  - `string`

  - `"computer-use-2024-10-22"`

  - `"computer-use-2025-01-24"`

  - `"output-128k-2025-02-19"`

  - `"mcp-client-2025-04-04"`

  - `"mcp-client-2025-11-20"`

  - `"dev-full-thinking-2025-05-14"`

  - `"interleaved-thinking-2025-05-14"`

  - `"code-execution-2025-05-22"`

  - `"context-1m-2025-08-07"`

  - `"context-management-2025-06-27"`

  - `"model-context-window-exceeded-2025-08-26"`

  - `"fast-mode-2026-02-01"`

  - `"output-300k-2026-03-24"`

  - `"user-profiles-2026-03-24"`

  - `"user-profiles-2026-08-18"`

  - `"user-profiles-2026-09-04"`

  - `"advisor-tool-2026-03-01"`

  - `"managed-agents-2026-04-01"`

  - `"dreaming-2026-04-21"`

  - `"thinking-token-count-2026-05-13"`

  - `"server-side-fallback-2026-06-01"`

  - `"server-side-fallback-2026-07-01"`

  - `"fallback-credit-2026-06-01"`

  - `"fallback-credit-2026-07-01"`

  - `"agent-memory-2026-07-22"`

  - `"mid-conversation-tool-changes-2026-07-01"`

  - `"compact-2026-01-12"`

  - `"computer-use-2025-11-24"`

  - `"mcp-tunnels-2026-06-22"`

  - `"structured-outputs-2025-11-13"`

  - `"task-budgets-2026-03-13"`

  - `"thinking-display-updates-2026-08-18"`

  - `"mid-conversation-output-config-2026-07-01"`

  - `"thinking-binding-controls-2026-08-01"`

  - `"mid-conversation-system-clear-at-2026-08-21"`

  - `"compact-2026-09-04"`

  - `"inline-tools-2026-09-15"`

  - `"mcp-client-2026-09-15"`

  - `"ce-plugins-2026-09-01"`

  - `"spend-limit-reads-2026-09-26"`

  - `"telemetry-destinations-2026-08-11"`

  - `"webhooks-2026-10-07"`

  - `"admin-user-sign-out-2026-10-08"`

  - `"message-threads-2026-08-12"`

  - `"analytics-usage-cost-2026-08-24"`

  - `"experimental-claude-tag-2026-10-21"`

  - `"admin-ip-allowlist-2026-10-22"`

  - `"ce-claude-code-managed-settings-2026-10-06"`

  - `"ce-connectors-2026-09-16"`

  - `"ce-project-tags-2026-10-09"`

  - `"efs-2026-10-01"`

  - `"google-managed-data-controls-2026-09-01"`

  - `"mcp-client-2026-11-21"`

  - `"platform-efs-attestation-2026-11-05"`

  - `"resumption-2026-10-08"`

  - `"thinking-display-titles-2026-12-01"`

  - `"user-profiles-billing-2026-10-01"`
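Since `anthropic-beta` is an array with one required value, a script may want to build the header so that value is always present. This sketch assumes the array is sent as a comma-separated list in a single header; `beta_header` is a hypothetical helper, and the extra beta in the call, `feature1`, is a placeholder only for illustration.

```bash
# Hypothetical helper: print an anthropic-beta header that always starts with
# the value this endpoint requires, followed by any extra betas passed as arguments.
beta_header() {
  local value beta
  value=managed-agents-2026-04-01
  for beta in "$@"; do
    case ",$value," in
      *",$beta,"*) ;;              # Already in the list: skip the duplicate.
      *) value="$value,$beta" ;;   # Assumption: values are joined with commas.
    esac
  done
  printf 'anthropic-beta: %s\n' "$value"
}

# The extra beta is a placeholder; this endpoint only requires the first value.
beta_header feature1
# prints anthropic-beta: managed-agents-2026-04-01,feature1
```

The output can be passed to curl as `-H "$(beta_header)"`.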

## Returns

- `BetaManagedAgentsDeletedMemoryStore object`

  Confirmation that a `memory_store` was deleted.

  - `type: "memory_store_deleted"`

  - `memory_store_id: string`

    ID of the deleted memory store (a `memstore_...` identifier). The store and all its memories and versions are no longer retrievable.

  - `id: string`

    **Deprecated**: Use `memory_store_id` instead.

    ID of the deleted memory store (a `memstore_...` identifier). The store and all its memories and versions are no longer retrievable.
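One way to consume this object is to confirm `type`, then read `memory_store_id` and fall back to the deprecated `id` only if it is missing. In this sketch, `json_field` and `deleted_store_id` are hypothetical helpers and `memstore_example` is a made-up ID. The `sed` extraction assumes the flat, string-only shape described above and is not a general JSON parser.

```bash
# Hypothetical helper: print the string value of key $2 from the JSON text in $1.
# Assumption: a flat object whose keys sit on the same line as their values.
json_field() {
  printf '%s\n' "$1" |
    sed -n "s/.*\"$2\"[[:space:]]*:[[:space:]]*\"\([^\"]*\)\".*/\1/p"
}

# Hypothetical helper: print the deleted store's ID, or fail if the body
# is not a deletion confirmation.
deleted_store_id() {
  local store_id
  [ "$(json_field "$1" type)" = memory_store_deleted ] || return 1
  store_id=$(json_field "$1" memory_store_id)
  # Use the deprecated field only when the preferred one is absent.
  [ -n "$store_id" ] || store_id=$(json_field "$1" id)
  printf '%s\n' "$store_id"
}

# memstore_example is a made-up ID.
deleted_store_id '{"id": "memstore_example", "memory_store_id": "memstore_example", "type": "memory_store_deleted"}'
# prints memstore_example
```

For anything beyond this small shape, a real JSON parser such as `jq` is the safer choice.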

## Example

```bash
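# --aws-sigv4 (curl 7.75.0 or later) signs the request with the key pair passed to --user.
# x-amz-security-token is needed only for temporary AWS credentials.
curl "https://bedrock.$AWS_REGION.amazonaws.com/anthropic/v1/memory_stores/$MEMORY_STORE_ID" \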
    -X DELETE \
    -H 'anthropic-version: 2026-10-21' \
    -H 'anthropic-beta: managed-agents-2026-04-01' \
    --aws-sigv4 "aws:amz:$AWS_REGION:bedrock" \
    --user "$AWS_ACCESS_KEY_ID:$AWS_SECRET_ACCESS_KEY" \
    -H "x-amz-security-token: $AWS_SESSION_TOKEN"
```
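In a script, the same request can be wrapped so that it stops on missing inputs, sends the session token only when one is set, and reports HTTP errors through the exit status. This is a sketch: `delete_memory_store` is a hypothetical helper, while the URL, headers, and environment variable names come from the curl command above.

```bash
# Hypothetical helper: delete the memory store whose ID is passed as $1.
delete_memory_store() {
  local url
  # ${var:?} aborts with an error if the value is unset or empty.
  url="https://bedrock.${AWS_REGION:?}.amazonaws.com/anthropic/v1/memory_stores/${1:?}"

  # Reuse the positional parameters as the curl argument list.
  set -- -X DELETE \
    -H 'anthropic-version: 2026-10-21' \
    -H 'anthropic-beta: managed-agents-2026-04-01' \
    --aws-sigv4 "aws:amz:$AWS_REGION:bedrock" \
    --user "${AWS_ACCESS_KEY_ID:?}:${AWS_SECRET_ACCESS_KEY:?}"

  # Long-term credentials have no session token, so add the header only if one is set.
  if [ -n "${AWS_SESSION_TOKEN:-}" ]; then
    set -- "$@" -H "x-amz-security-token: $AWS_SESSION_TOKEN"
  fi

  # --fail makes curl exit nonzero when the HTTP status is 400 or higher.
  curl --silent --show-error --fail "$@" "$url"
}
```

Call it as `delete_memory_store "$MEMORY_STORE_ID"`. On success, curl writes the response body to standard output.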

### Response (200)

```json
{
  "id": "id",
  "memory_store_id": "memory_store_id",
  "type": "memory_store_deleted"
}
```