---
title: Delete a Memory Store
url: https://platform.claude.com/docs/en/api/beta/memory_stores/delete
---

# Delete a Memory Store

See the [Amazon Bedrock version](/docs/en/api/http/beta/bedrock/memory_stores/delete.md) of this page.

**DELETE** `/v1/memory_stores/{memory_store_id}`

Permanently deletes a memory store.

## Path parameters

- `memory_store_id: string`

  The ID of the memory store to delete (`memstore_...`).

  Deleting a store also deletes all of its memories and memory versions. The deletion can't be undone.
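
Because the deletion is irreversible, a script may want to check the ID before sending the request. The following is a minimal sketch of such a guard. The `confirm_delete` helper is hypothetical, and it assumes only that valid IDs start with `memstore_`.

```bash
# Hypothetical helper: succeeds only if the ID looks like a memory store ID
# and the operator retypes it exactly on standard input.
confirm_delete() {
  local store_id="$1" answer

  # Assumption: a valid ID is "memstore_" followed by at least one character.
  # This also rejects an empty or unset ID.
  case "$store_id" in
    memstore_?*) ;;
    *) echo "Not a memory store ID: $store_id" >&2; return 1 ;;
  esac

  printf 'Retype %s to delete it and all of its memories: ' "$store_id" >&2
  read -r answer || return 1
  [ "$answer" = "$store_id" ]
}
```

Chaining it as `confirm_delete "$MEMORY_STORE_ID" && curl ...` sends the request only after both checks pass.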

## Headers

- `"anthropic-version": optional string`

  The version of the Claude API you want to use.

  Read more about [versioning and our version history](https://platform.claude.com/docs/en/api/versioning?sdk=http).

- `"anthropic-beta": optional array of AnthropicBeta`

  Although this header is typed as optional, this endpoint is in beta, so requests must include `agent-memory-2026-07-22` or `managed-agents-2026-04-01` in it.

  - `string`

  - `"computer-use-2024-10-22"`

  - `"computer-use-2025-01-24"`

  - `"output-128k-2025-02-19"`

  - `"mcp-client-2025-04-04"`

  - `"mcp-client-2025-11-20"`

  - `"dev-full-thinking-2025-05-14"`

  - `"interleaved-thinking-2025-05-14"`

  - `"code-execution-2025-05-22"`

  - `"context-1m-2025-08-07"`

  - `"context-management-2025-06-27"`

  - `"model-context-window-exceeded-2025-08-26"`

  - `"fast-mode-2026-02-01"`

  - `"output-300k-2026-03-24"`

  - `"user-profiles-2026-03-24"`

  - `"user-profiles-2026-08-18"`

  - `"user-profiles-2026-09-04"`

  - `"advisor-tool-2026-03-01"`

  - `"managed-agents-2026-04-01"`

  - `"dreaming-2026-04-21"`

  - `"thinking-token-count-2026-05-13"`

  - `"server-side-fallback-2026-06-01"`

  - `"server-side-fallback-2026-07-01"`

  - `"fallback-credit-2026-06-01"`

  - `"fallback-credit-2026-07-01"`

  - `"agent-memory-2026-07-22"`

  - `"mid-conversation-tool-changes-2026-07-01"`

  - `"compact-2026-01-12"`

  - `"computer-use-2025-11-24"`

  - `"mcp-tunnels-2026-06-22"`

  - `"structured-outputs-2025-11-13"`

  - `"task-budgets-2026-03-13"`

  - `"thinking-display-updates-2026-08-18"`

  - `"mid-conversation-output-config-2026-07-01"`

  - `"thinking-binding-controls-2026-08-01"`

  - `"mid-conversation-system-clear-at-2026-08-21"`

  - `"compact-2026-09-04"`

  - `"inline-tools-2026-09-15"`

  - `"mcp-client-2026-09-15"`

  - `"ce-plugins-2026-09-01"`

  - `"spend-limit-reads-2026-09-26"`

  - `"telemetry-destinations-2026-08-11"`

  - `"webhooks-2026-10-07"`

  - `"admin-user-sign-out-2026-10-08"`

  - `"message-threads-2026-08-12"`

  - `"analytics-usage-cost-2026-08-24"`

  - `"experimental-claude-tag-2026-10-21"`

  - `"admin-ip-allowlist-2026-10-22"`

  - `"ce-claude-code-managed-settings-2026-10-06"`

  - `"ce-connectors-2026-09-16"`

  - `"ce-project-tags-2026-10-09"`

  - `"efs-2026-10-01"`

  - `"google-managed-data-controls-2026-09-01"`

  - `"mcp-client-2026-11-21"`

  - `"platform-efs-attestation-2026-11-05"`

  - `"resumption-2026-10-08"`

  - `"thinking-display-titles-2026-12-01"`

  - `"user-profiles-billing-2026-10-01"`

- `"anthropic-workspace-id": optional string`

  Optional header to select the Workspace for this request. The value is a Workspace ID (for example, `wrkspc_011CZkZaBF1tNoB5wlCeusgy`).

  Only needed for credentials that can act on more than one Workspace. A credential that belongs to a specific Workspace may omit it; if sent, it must match that Workspace.
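
One way to apply these header rules is to always send the version and beta headers and add `anthropic-workspace-id` only when a Workspace is selected. The sketch below reuses the header values from this page's examples. The `delete_memory_store` function and the `ANTHROPIC_WORKSPACE_ID` variable are hypothetical names.

```bash
# Hypothetical helper: deletes the store whose ID is passed as $1.
delete_memory_store() {
  local store_id="$1"

  # Reuse the positional parameters as the curl argument list.
  set -- -X DELETE \
    -H 'anthropic-version: 2026-10-21' \
    -H 'anthropic-beta: agent-memory-2026-07-22' \
    -H "Authorization: Bearer $ANTHROPIC_API_KEY"

  # Assumption: ANTHROPIC_WORKSPACE_ID holds a wrkspc_... ID when the
  # credential can act on more than one Workspace, and is unset otherwise.
  if [ -n "${ANTHROPIC_WORKSPACE_ID:-}" ]; then
    set -- "$@" -H "anthropic-workspace-id: $ANTHROPIC_WORKSPACE_ID"
  fi

  curl "$@" "https://api.anthropic.com/v1/memory_stores/$store_id"
}
```

Leaving the variable unset for a single-Workspace credential avoids sending an ID that does not match that Workspace.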

## Returns

- `BetaManagedAgentsDeletedMemoryStore object`

  Confirmation that a `memory_store` was deleted.

  - `type: "memory_store_deleted"`

  - `memory_store_id: string`

    ID of the deleted memory store (a `memstore_...` identifier). The store and all its memories and versions are no longer retrievable.

  - `id: string`

    **Deprecated**: Use `memory_store_id` instead.

    ID of the deleted memory store (a `memstore_...` identifier). The store and all its memories and versions are no longer retrievable.
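
A client reading this object can check `type`, then prefer `memory_store_id` and fall back to the deprecated `id` only if it is missing. The sketch below shows that order. Both function names are hypothetical, and the `sed` extraction assumes a flat object of simple string values like the one this endpoint returns.

```bash
# Hypothetical helper: prints the string value of key $1 in JSON text $2.
# Assumption: flat JSON, with no escaped quotes inside values.
json_string() {
  printf '%s\n' "$2" |
    sed -n "s/.*\"$1\"[[:space:]]*:[[:space:]]*\"\([^\"]*\)\".*/\1/p"
}

# Hypothetical helper: prints the deleted store's ID, or fails if the body
# is not a deletion confirmation.
deleted_store_id() {
  local body="$1" store_id
  [ "$(json_string type "$body")" = "memory_store_deleted" ] || return 1

  # Prefer memory_store_id; use the deprecated id only as a fallback.
  store_id=$(json_string memory_store_id "$body")
  echo "${store_id:-$(json_string id "$body")}"
}
```

Where `jq` is available, `jq -r '.memory_store_id // .id'` expresses the same fallback with a real JSON parser.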

## Example

```bash
# Requires MEMORY_STORE_ID and ANTHROPIC_API_KEY to be set.
curl "https://api.anthropic.com/v1/memory_stores/$MEMORY_STORE_ID" \
    -X DELETE \
    -H 'anthropic-version: 2026-10-21' \
    -H 'anthropic-beta: agent-memory-2026-07-22' \
    -H "Authorization: Bearer $ANTHROPIC_API_KEY"
```

### Response (200)

```json
{
  "id": "id",
  "memory_store_id": "memory_store_id",
  "type": "memory_store_deleted"
}
```
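
By default, `curl` exits with status 0 even when the server returns an HTTP error, so a script should check the status code itself. The sketch below treats only the documented 200 response as success. The `delete_and_check` name is hypothetical, and treating every other status as a failure is an assumption.

```bash
# Hypothetical helper: deletes store $1 and fails unless the API returns 200.
delete_and_check() {
  local http_code

  # -o discards the body; -w prints only the HTTP status code.
  http_code=$(curl -sS -o /dev/null -w '%{http_code}' \
    "https://api.anthropic.com/v1/memory_stores/$1" \
    -X DELETE \
    -H 'anthropic-version: 2026-10-21' \
    -H 'anthropic-beta: agent-memory-2026-07-22' \
    -H "Authorization: Bearer $ANTHROPIC_API_KEY") || return 1

  # Assumption: any status other than 200 means the deletion is unconfirmed.
  if [ "$http_code" != "200" ]; then
    echo "Delete failed with HTTP $http_code" >&2
    return 1
  fi
  echo "Deleted $1"
}
```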

## Example (Claude Platform on AWS)

```bash
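# Signs the request with AWS SigV4 (--aws-sigv4 requires curl 7.75.0 or later).
# The x-amz-security-token header carries the session token for temporary credentials.
curl "https://aws-external-anthropic.$AWS_REGION.api.aws/v1/memory_stores/$MEMORY_STORE_ID" \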
    -X DELETE \
    -H 'anthropic-version: 2026-10-21' \
    -H 'anthropic-beta: agent-memory-2026-07-22' \
    --aws-sigv4 "aws:amz:$AWS_REGION:aws-external-anthropic" \
    --user "$AWS_ACCESS_KEY_ID:$AWS_SECRET_ACCESS_KEY" \
    -H "x-amz-security-token: $AWS_SESSION_TOKEN" \
    -H "anthropic-workspace-id: $ANTHROPIC_AWS_WORKSPACE_ID"
```

## Example (Google Cloud, Anthropic managed)

```bash
# Authenticates with an access token from Application Default Credentials.
curl "https://claude.googleapis.com/v1/projects/$ANTHROPIC_GOOGLE_CLOUD_PROJECT/locations/global/workspaces/$ANTHROPIC_GOOGLE_CLOUD_WORKSPACE_ID/invoke/v1/memory_stores/$MEMORY_STORE_ID" \
    -X DELETE \
    -H 'anthropic-version: 2026-10-21' \
    -H 'anthropic-beta: agent-memory-2026-07-22' \
    -H "Authorization: Bearer $(gcloud auth application-default print-access-token)"
```