---
title: Delete a Message Batch
url: https://platform.claude.com/docs/en/api/beta/messages/batches/delete
---

# Delete a Message Batch

**DELETE** `/v1/messages/batches/{message_batch_id}`

Delete a Message Batch.

A Message Batch can be deleted only after it has finished processing. To delete an in-progress batch, cancel it first, then delete it once processing has finished.
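
The cancel-then-delete order can be sketched as a small shell function. This is a minimal sketch, assuming a retrieve endpoint at `GET /v1/messages/batches/{message_batch_id}`, a cancel endpoint at `POST /v1/messages/batches/{message_batch_id}/cancel`, and a `processing_status` field with the values `in_progress` and `ended`. This page describes none of those, so check them against their own reference pages. The helper names, `POLL_SECONDS`, and the 60-attempt limit are hypothetical.

```bash
BATCHES_URL="https://api.anthropic.com/v1/messages/batches"

# Hypothetical helper: send an authenticated request. $1 = method, $2 = path.
batch_api() {
  curl --silent --show-error --fail -X "$1" "$BATCHES_URL/$2" \
      -H 'anthropic-version: 2026-10-21' \
      -H "Authorization: Bearer $ANTHROPIC_API_KEY"
}

# Hypothetical helper: print the batch state.
# Assumption: the retrieve response has a `processing_status` string field.
batch_state() {
  batch_api GET "$1" |
    sed -n 's/.*"processing_status"[[:space:]]*:[[:space:]]*"\([^"]*\)".*/\1/p'
}

# Hypothetical helper: cancel if needed, wait for processing to end, then delete.
cancel_and_delete() {
  state=$(batch_state "$1")

  # Assumption: in-progress batches are canceled via POST .../cancel.
  if [ "$state" = "in_progress" ]; then
    batch_api POST "$1/cancel" > /dev/null || return 1
  fi

  # Poll until the batch reports `ended` (assumed value).
  attempts=0
  while [ "$state" != "ended" ]; do
    # Give up if the state could not be read or the attempt limit is reached.
    if [ -z "$state" ] || [ "$attempts" -ge 60 ]; then
      return 1
    fi
    sleep "${POLL_SECONDS:-10}"
    state=$(batch_state "$1")
    attempts=$((attempts + 1))
  done

  batch_api DELETE "$1"
}
```

Call it as `cancel_and_delete "$MESSAGE_BATCH_ID"`. The sketch polls after canceling, rather than deleting right away, because it assumes cancellation may not take effect instantly.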

Learn more about the Message Batches API in our [user guide](https://platform.claude.com/docs/en/build-with-claude/batch-processing?sdk=http).

## Path parameters

- `message_batch_id: string`

  ID of the Message Batch.

## Headers

- `"anthropic-version": optional string`

  The version of the Claude API you want to use.

  Read more in our [versioning and version history guide](https://platform.claude.com/docs/en/api/versioning?sdk=http).

- `"anthropic-beta": optional array of AnthropicBeta`

  Optional header that specifies the beta version(s) you want to use. Each entry is a `string` or one of the following named values.

  - `string`

  - `"computer-use-2024-10-22"`

  - `"computer-use-2025-01-24"`

  - `"output-128k-2025-02-19"`

  - `"mcp-client-2025-04-04"`

  - `"mcp-client-2025-11-20"`

  - `"dev-full-thinking-2025-05-14"`

  - `"interleaved-thinking-2025-05-14"`

  - `"code-execution-2025-05-22"`

  - `"context-1m-2025-08-07"`

  - `"context-management-2025-06-27"`

  - `"model-context-window-exceeded-2025-08-26"`

  - `"fast-mode-2026-02-01"`

  - `"output-300k-2026-03-24"`

  - `"user-profiles-2026-03-24"`

  - `"user-profiles-2026-08-18"`

  - `"user-profiles-2026-09-04"`

  - `"advisor-tool-2026-03-01"`

  - `"managed-agents-2026-04-01"`

  - `"dreaming-2026-04-21"`

  - `"thinking-token-count-2026-05-13"`

  - `"server-side-fallback-2026-06-01"`

  - `"server-side-fallback-2026-07-01"`

  - `"fallback-credit-2026-06-01"`

  - `"fallback-credit-2026-07-01"`

  - `"agent-memory-2026-07-22"`

  - `"mid-conversation-tool-changes-2026-07-01"`

  - `"compact-2026-01-12"`

  - `"computer-use-2025-11-24"`

  - `"mcp-tunnels-2026-06-22"`

  - `"structured-outputs-2025-11-13"`

  - `"task-budgets-2026-03-13"`

  - `"thinking-display-updates-2026-08-18"`

  - `"mid-conversation-output-config-2026-07-01"`

  - `"thinking-binding-controls-2026-08-01"`

  - `"mid-conversation-system-clear-at-2026-08-21"`

  - `"compact-2026-09-04"`

  - `"inline-tools-2026-09-15"`

  - `"mcp-client-2026-09-15"`

  - `"ce-plugins-2026-09-01"`

  - `"spend-limit-reads-2026-09-26"`

  - `"telemetry-destinations-2026-08-11"`

  - `"webhooks-2026-10-07"`

  - `"admin-user-sign-out-2026-10-08"`

  - `"message-threads-2026-08-12"`

  - `"analytics-usage-cost-2026-08-24"`

  - `"experimental-claude-tag-2026-10-21"`

  - `"admin-ip-allowlist-2026-10-22"`

  - `"ce-claude-code-managed-settings-2026-10-06"`

  - `"ce-connectors-2026-09-16"`

  - `"ce-project-tags-2026-10-09"`

  - `"efs-2026-10-01"`

  - `"google-managed-data-controls-2026-09-01"`

  - `"mcp-client-2026-11-21"`

  - `"platform-efs-attestation-2026-11-05"`

  - `"resumption-2026-10-08"`

  - `"thinking-display-titles-2026-12-01"`

  - `"user-profiles-billing-2026-10-01"`

- `"anthropic-workspace-id": optional string`

  Optional header to select the Workspace for this request. The value is a Workspace ID (for example, `wrkspc_011CZkZaBF1tNoB5wlCeusgy`).

  Needed only for credentials that can act on more than one Workspace. A credential that belongs to a specific Workspace may omit the header; if the header is sent, its value must match that Workspace.
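
One way to handle these optional headers is to send each one only when a value is set. The following is a minimal sketch, with multiple beta versions passed as a single comma-separated header value. The function `delete_batch` is a hypothetical name.

```bash
# Hypothetical helper: delete a batch, adding optional headers only when set.
delete_batch() {
  batch_id=$1

  # Reuse the positional parameters as the list of curl header arguments.
  set -- -H 'anthropic-version: 2026-10-21' \
         -H "Authorization: Bearer $ANTHROPIC_API_KEY"

  # Several beta versions are joined with commas in one value.
  if [ -n "${ANTHROPIC_BETAS:-}" ]; then
    set -- "$@" -H "anthropic-beta: $ANTHROPIC_BETAS"
  fi

  # Needed only when the credential can act on more than one Workspace.
  if [ -n "${ANTHROPIC_WORKSPACE_ID:-}" ]; then
    set -- "$@" -H "anthropic-workspace-id: $ANTHROPIC_WORKSPACE_ID"
  fi

  curl "https://api.anthropic.com/v1/messages/batches/$batch_id" -X DELETE "$@"
}
```

For example, set `ANTHROPIC_WORKSPACE_ID=wrkspc_011CZkZaBF1tNoB5wlCeusgy` and then run `delete_batch "$MESSAGE_BATCH_ID"` to target that Workspace. Leaving the variable unset omits the header instead of sending an empty value.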

## Returns

- `BetaDeletedMessageBatch object`

  - `type: "message_batch_deleted"`

    Deleted object type.

    For Message Batches, this is always `"message_batch_deleted"`.

    default: `"message_batch_deleted"`

  - `message_batch_id: string`

    ID of the Message Batch.

  - `id: string`

    **Deprecated**: Use `message_batch_id` instead; `id` always has the same value.

    ID of the Message Batch.
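
A client can confirm the deletion by checking `type` and then reading `message_batch_id` rather than the deprecated `id`. This is a minimal sketch with hypothetical helper names. It assumes each key and its string value sit on the same line and contain no escaped quotes, and its fallback to `id` assumes you might also process responses that carry only that field.

```bash
# Hypothetical helper: print the first string value for key $1 in JSON text $2.
# Assumption: key and value share a line and contain no escaped quotes.
json_string_field() {
  printf '%s\n' "$2" |
    sed -n "s/.*\"$1\"[[:space:]]*:[[:space:]]*\"\([^\"]*\)\".*/\1/p" |
    head -n 1
}

# Hypothetical helper: print the deleted batch ID, or fail on any other type.
deleted_batch_id() {
  [ "$(json_string_field type "$1")" = "message_batch_deleted" ] || return 1

  # Prefer `message_batch_id`; fall back to the deprecated `id` if it is absent.
  batch_id=$(json_string_field message_batch_id "$1")
  [ -n "$batch_id" ] || batch_id=$(json_string_field id "$1")
  printf '%s\n' "$batch_id"
}

response='{
  "id": "msgbatch_013Zva2CMHLNnXjNJJKqJ2EF",
  "message_batch_id": "msgbatch_013Zva2CMHLNnXjNJJKqJ2EF",
  "type": "message_batch_deleted"
}'
deleted_batch_id "$response"  # prints msgbatch_013Zva2CMHLNnXjNJJKqJ2EF
```

The `sed` match keeps the sketch free of extra dependencies; a real JSON parser such as `jq` is likely the sturdier choice in production scripts.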

## Errors

In addition to the general [HTTP errors](https://platform.claude.com/docs/en/api/errors?sdk=http) that any method can return, this method can return the following codes.

Each code is the value of `error.details.error_code` in the response body.

- `claude_code_key_creator_not_member` (HTTP status 400)

  The API key belongs to the Claude Code workspace, and the user who created it is no longer a member of the organization or of that workspace.

- `organization_on_hold` (HTTP status 400)

  Anthropic has disabled the organization for trust and safety reasons. An organization disabled for any other reason, such as billing, does not get this code. `appeal_url`, when present, is where the organization can appeal.
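
Because both codes share HTTP status 400, the status alone cannot tell them apart, so a client would branch on `error_code`. This is a minimal sketch: the helper names and messages are hypothetical, the sample body is trimmed to the `error.details.error_code` path, and the lookup matches `appeal_url` anywhere in the body because this page does not state its exact location.

```bash
# Hypothetical helper: print the first string value for key $1 in JSON text $2.
# Assumption: key and value share a line and contain no escaped quotes.
json_string_field() {
  printf '%s\n' "$2" |
    sed -n "s/.*\"$1\"[[:space:]]*:[[:space:]]*\"\([^\"]*\)\".*/\1/p" |
    head -n 1
}

# Hypothetical helper: turn an error response body into a short message.
describe_error() {
  case "$(json_string_field error_code "$1")" in
    claude_code_key_creator_not_member)
      echo "API key creator is no longer a member"
      ;;
    organization_on_hold)
      # `appeal_url` may be absent, so mention it only when it is present.
      appeal_url=$(json_string_field appeal_url "$1")
      echo "Organization on hold${appeal_url:+; appeal at $appeal_url}"
      ;;
    *)
      echo "See the general HTTP errors"
      ;;
  esac
}

# Assumed, trimmed body: real responses may include more fields.
body='{"error": {"details": {"error_code": "organization_on_hold"}}}'
describe_error "$body"  # prints Organization on hold
```

The default branch covers responses with no `error_code` as well as codes not listed on this page.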

## Example

```bash
# Requires MESSAGE_BATCH_ID and ANTHROPIC_API_KEY to be set.
curl "https://api.anthropic.com/v1/messages/batches/$MESSAGE_BATCH_ID" \
    -X DELETE \
    -H 'anthropic-version: 2026-10-21' \
    -H "Authorization: Bearer $ANTHROPIC_API_KEY"
```

### Response (200)

```json
{
  "id": "msgbatch_013Zva2CMHLNnXjNJJKqJ2EF",
  "message_batch_id": "msgbatch_013Zva2CMHLNnXjNJJKqJ2EF",
  "type": "message_batch_deleted"
}
```

## Example (Claude Platform on AWS)

```bash
# Signs the request with AWS Signature Version 4 using the AWS credentials in the environment.
curl "https://aws-external-anthropic.$AWS_REGION.api.aws/v1/messages/batches/$MESSAGE_BATCH_ID" \
    -X DELETE \
    -H 'anthropic-version: 2026-10-21' \
    --aws-sigv4 "aws:amz:$AWS_REGION:aws-external-anthropic" \
    --user "$AWS_ACCESS_KEY_ID:$AWS_SECRET_ACCESS_KEY" \
    -H "x-amz-security-token: $AWS_SESSION_TOKEN" \
    -H "anthropic-workspace-id: $ANTHROPIC_AWS_WORKSPACE_ID"
```

## Example (Google Cloud, Anthropic managed)

```bash
# Authenticates with an access token from Application Default Credentials.
curl "https://claude.googleapis.com/v1/projects/$ANTHROPIC_GOOGLE_CLOUD_PROJECT/locations/global/workspaces/$ANTHROPIC_GOOGLE_CLOUD_WORKSPACE_ID/invoke/v1/messages/batches/$MESSAGE_BATCH_ID" \
    -X DELETE \
    -H 'anthropic-version: 2026-10-21' \
    -H "Authorization: Bearer $(gcloud auth application-default print-access-token)"
```