---
title: Delete a Telemetry Destination
url: https://platform.claude.com/docs/en/api/beta/organization/telemetry_destinations/delete
---

# Delete a Telemetry Destination

**DELETE** `/v1/organizations/telemetry_destinations/{destination_id}`

Delete a telemetry destination and its workspace list.

After deletion, the API stops sending spans to the destination. Spans from the workspaces it covered still go to any other destinations that cover those workspaces. Deletion is permanent: a deleted destination can't be read, listed, or restored.
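
A workspace keeps exporting spans only if another destination also covers it, so it can help to check for gaps before deleting. A minimal sketch, assuming you already have the coverage as plain `destination workspace` pairs. The pair format, the IDs, and the `uncovered_after_delete` helper are hypothetical and are not part of the API.

```bash
# Hypothetical coverage data: one "destination workspace" pair per line.
coverage='tdst_example_a workspace_1
tdst_example_a workspace_2
tdst_example_b workspace_2'

# Hypothetical helper: print the workspaces covered by destination $1
# and by no other destination.
uncovered_after_delete() {
  printf '%s\n' "$coverage" | awk -v gone="$1" '
    $1 == gone { affected[$2] = 1; next }  # covered by the destination to delete
    { kept[$2] = 1 }                       # covered by some other destination
    END { for (ws in affected) if (!(ws in kept)) print ws }
  ' | sort
}

uncovered_after_delete tdst_example_a  # prints workspace_1
```

In this sample, deleting `tdst_example_a` leaves `workspace_1` with no destination, while `workspace_2` still sends spans to `tdst_example_b`.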

See the [OpenTelemetry export guide](https://platform.claude.com/docs/en/manage-claude/opentelemetry/api?sdk=http#delivery-and-health) to learn more about managing a destination.

## Path parameters

- `destination_id: string`

  ID of the destination (`tdst_...`).
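
An empty or mistyped shell variable produces the wrong request path, so a script can check the ID before building the URL. A minimal sketch that assumes only the `tdst_` prefix; the `is_destination_id` helper and the sample ID are hypothetical.

```bash
# Hypothetical helper: succeed only if $1 is "tdst_" plus at least one character.
# Assumption: the prefix is the only part of the ID format being checked.
is_destination_id() {
  case "$1" in
    tdst_?*) return 0 ;;
    *) return 1 ;;
  esac
}

# "tdst_example" is a hypothetical ID.
if is_destination_id "tdst_example"; then
  echo "looks like a destination ID"
fi
```

A passing check does not mean the destination exists; only the API can confirm that.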

## Headers

- `"anthropic-version": optional string`

  The version of the Claude API you want to use.

  See the [versioning guide](https://platform.claude.com/docs/en/api/versioning?sdk=http) for details and the version history.

- `"anthropic-beta": optional array of AnthropicBeta`

  Optional header that specifies one or more beta versions to use.

  - `string`

  - `"computer-use-2024-10-22"`

  - `"computer-use-2025-01-24"`

  - `"output-128k-2025-02-19"`

  - `"mcp-client-2025-04-04"`

  - `"mcp-client-2025-11-20"`

  - `"dev-full-thinking-2025-05-14"`

  - `"interleaved-thinking-2025-05-14"`

  - `"code-execution-2025-05-22"`

  - `"context-1m-2025-08-07"`

  - `"context-management-2025-06-27"`

  - `"model-context-window-exceeded-2025-08-26"`

  - `"fast-mode-2026-02-01"`

  - `"output-300k-2026-03-24"`

  - `"user-profiles-2026-03-24"`

  - `"user-profiles-2026-08-18"`

  - `"user-profiles-2026-09-04"`

  - `"advisor-tool-2026-03-01"`

  - `"managed-agents-2026-04-01"`

  - `"dreaming-2026-04-21"`

  - `"thinking-token-count-2026-05-13"`

  - `"server-side-fallback-2026-06-01"`

  - `"server-side-fallback-2026-07-01"`

  - `"fallback-credit-2026-06-01"`

  - `"fallback-credit-2026-07-01"`

  - `"agent-memory-2026-07-22"`

  - `"mid-conversation-tool-changes-2026-07-01"`

  - `"compact-2026-01-12"`

  - `"computer-use-2025-11-24"`

  - `"mcp-tunnels-2026-06-22"`

  - `"structured-outputs-2025-11-13"`

  - `"task-budgets-2026-03-13"`

  - `"thinking-display-updates-2026-08-18"`

  - `"mid-conversation-output-config-2026-07-01"`

  - `"thinking-binding-controls-2026-08-01"`

  - `"mid-conversation-system-clear-at-2026-08-21"`

  - `"compact-2026-09-04"`

  - `"inline-tools-2026-09-15"`

  - `"mcp-client-2026-09-15"`

  - `"ce-plugins-2026-09-01"`

  - `"spend-limit-reads-2026-09-26"`

  - `"telemetry-destinations-2026-08-11"`

  - `"webhooks-2026-10-07"`

  - `"admin-user-sign-out-2026-10-08"`

  - `"message-threads-2026-08-12"`

  - `"analytics-usage-cost-2026-08-24"`

  - `"experimental-claude-tag-2026-10-21"`

  - `"admin-ip-allowlist-2026-10-22"`

  - `"ce-claude-code-managed-settings-2026-10-06"`

  - `"ce-connectors-2026-09-16"`

  - `"ce-project-tags-2026-10-09"`

  - `"efs-2026-10-01"`

  - `"google-managed-data-controls-2026-09-01"`

  - `"mcp-client-2026-11-21"`

  - `"platform-efs-attestation-2026-11-05"`

  - `"resumption-2026-10-08"`

  - `"thinking-display-titles-2026-12-01"`

  - `"user-profiles-billing-2026-10-01"`

## Returns

- `BetaDeletedTelemetryDestination object`

  Confirmation that a destination was deleted.

  - `type: "telemetry_destination_deleted"`

  - `telemetry_destination_id: string`

    ID of the deleted destination (`tdst_...`).
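
A script can use both fields to confirm that the intended destination was deleted. A minimal sketch using Bash regular expressions, assuming the flat two-field object described here; the `deletion_confirmed` helper and the sample ID are hypothetical.

```bash
# Hypothetical helper: succeed if body $1 confirms deletion of destination $2.
# Assumption: the body is a flat object with no escaped quotes in its values.
deletion_confirmed() {
  local body=$1 id=$2
  local type_re='"type"[[:space:]]*:[[:space:]]*"telemetry_destination_deleted"'
  local id_re='"telemetry_destination_id"[[:space:]]*:[[:space:]]*"([^"]*)"'
  [[ $body =~ $type_re ]] || return 1  # wrong or missing type
  [[ $body =~ $id_re ]] || return 1    # missing ID
  [[ ${BASH_REMATCH[1]} == "$id" ]]    # returned ID must match the request
}

# "tdst_example" is a hypothetical ID.
body='{"telemetry_destination_id": "tdst_example", "type": "telemetry_destination_deleted"}'
if deletion_confirmed "$body" tdst_example; then
  echo "deleted"
fi
```

Pattern matching keeps the sketch free of dependencies; a JSON parser such as `jq` is the sturdier choice for anything larger.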

## Example

```bash
# Set DESTINATION_ID (tdst_...) and ANTHROPIC_API_KEY before running.
curl "https://api.anthropic.com/v1/organizations/telemetry_destinations/${DESTINATION_ID}" \
    -X DELETE \
    -H 'anthropic-version: 2026-10-21' \
    -H "Authorization: Bearer $ANTHROPIC_API_KEY"
```

### Response (200)

```json
{
  "telemetry_destination_id": "telemetry_destination_id",
  "type": "telemetry_destination_deleted"
}
```
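
Since a deleted destination can't be restored, an interactive script may want a confirmation step and a nonzero exit status on HTTP errors. A minimal sketch that wraps the same request; the `delete_destination` helper and the retype prompt are hypothetical additions, not API behavior.

```bash
# Hypothetical wrapper: ask the user to retype the ID, then send the DELETE.
delete_destination() {
  local id=$1 typed
  read -r -p "Retype $id to delete it permanently: " typed
  if [[ -z $id || $typed != "$id" ]]; then
    echo "aborted" >&2
    return 1
  fi
  # --fail makes curl exit nonzero on HTTP status 400 or above.
  curl --fail --silent --show-error \
    "https://api.anthropic.com/v1/organizations/telemetry_destinations/${id}" \
    -X DELETE \
    -H 'anthropic-version: 2026-10-21' \
    -H "Authorization: Bearer ${ANTHROPIC_API_KEY}"
}
```

Call it as `delete_destination "$DESTINATION_ID"`. With `--fail`, curl does not print the body of an error response.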

## Example (Claude Platform on AWS)

```bash
# Signs the request with AWS SigV4 (--aws-sigv4 needs curl 7.75.0 or later).
curl "https://aws-external-anthropic.${AWS_REGION}.api.aws/v1/organizations/telemetry_destinations/${DESTINATION_ID}" \
    -X DELETE \
    -H 'anthropic-version: 2026-10-21' \
    --aws-sigv4 "aws:amz:${AWS_REGION}:aws-external-anthropic" \
    --user "$AWS_ACCESS_KEY_ID:$AWS_SECRET_ACCESS_KEY" \
    -H "x-amz-security-token: $AWS_SESSION_TOKEN" \
    -H "anthropic-workspace-id: $ANTHROPIC_AWS_WORKSPACE_ID"
```

## Example (Google Cloud, Anthropic managed)

```bash
# Authenticates with an access token from Application Default Credentials.
curl "https://claude.googleapis.com/v1/projects/${ANTHROPIC_GOOGLE_CLOUD_PROJECT}/locations/global/claudeOrganization/invoke/v1/organizations/telemetry_destinations/${DESTINATION_ID}" \
    -X DELETE \
    -H 'anthropic-version: 2026-10-21' \
    -H "Authorization: Bearer $(gcloud auth application-default print-access-token)"
```
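
The Claude API, AWS, and Google Cloud requests share the same endpoint path and differ in the base URL and authentication. A minimal sketch that builds the URL for each platform from the bases used on this page; the `destination_url` helper, the labels `api`, `aws`, and `gcp`, and the sample ID are hypothetical.

```bash
# Hypothetical helper: print the endpoint URL for platform $1 and destination $2.
destination_url() {
  local base
  case "$1" in  # the labels api, aws, and gcp are hypothetical
    api) base="https://api.anthropic.com" ;;
    aws) base="https://aws-external-anthropic.${AWS_REGION}.api.aws" ;;
    gcp) base="https://claude.googleapis.com/v1/projects/${ANTHROPIC_GOOGLE_CLOUD_PROJECT}/locations/global/claudeOrganization/invoke" ;;
    *) echo "unknown platform: $1" >&2; return 1 ;;
  esac
  # The path after the base is the same on every platform.
  printf '%s/v1/organizations/telemetry_destinations/%s\n' "$base" "$2"
}

destination_url api tdst_example
# prints https://api.anthropic.com/v1/organizations/telemetry_destinations/tdst_example
```

The helper covers the URL only; each platform still needs its own authentication options.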