---
title: Delete a Vault
url: https://platform.claude.com/docs/en/api/beta/vaults/delete
---

# Delete a Vault

**DELETE** `/v1/vaults/{vault_id}`

Deletes the vault identified by `vault_id` and returns a confirmation object containing the deleted vault's ID.

## Path parameters

- `vault_id: string`

  Unique identifier of the vault to delete.
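
Because `vault_id` is substituted directly into the path, an unset shell variable would silently produce a request to `/v1/vaults/`. A minimal guard against that might look like the sketch below. The `vault_path` helper is hypothetical, and it assumes every vault ID starts with the `vlt_` prefix shown in the response fields.

```bash
# Hypothetical helper: print the request path for a vault ID.
# Assumption: valid IDs start with "vlt_" followed by at least one character.
vault_path() {
  case "${1:-}" in
    vlt_?*) printf '/v1/vaults/%s\n' "$1" ;;
    *)
      echo "refusing to build a path for vault ID '${1:-}'" >&2
      return 1
      ;;
  esac
}

vault_path "vlt_011CZkZDLs7fYzm1hXNPeRjv"
# prints /v1/vaults/vlt_011CZkZDLs7fYzm1hXNPeRjv
```

The check only catches empty or obviously malformed values; it does not confirm that the vault exists.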

## Headers

- `"anthropic-version": optional string`

  The version of the Claude API you want to use.

  For details, see [versioning and version history](https://platform.claude.com/docs/en/api/versioning?sdk=http).

- `"anthropic-beta": optional array of AnthropicBeta`

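  Although the header is typed as optional, this endpoint is in beta, so requests must send `managed-agents-2026-04-01` in it. Each array element is either a `string` or one of the named values listed below.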

  - `string`

  - `"computer-use-2024-10-22"`

  - `"computer-use-2025-01-24"`

  - `"output-128k-2025-02-19"`

  - `"mcp-client-2025-04-04"`

  - `"mcp-client-2025-11-20"`

  - `"dev-full-thinking-2025-05-14"`

  - `"interleaved-thinking-2025-05-14"`

  - `"code-execution-2025-05-22"`

  - `"context-1m-2025-08-07"`

  - `"context-management-2025-06-27"`

  - `"model-context-window-exceeded-2025-08-26"`

  - `"fast-mode-2026-02-01"`

  - `"output-300k-2026-03-24"`

  - `"user-profiles-2026-03-24"`

  - `"user-profiles-2026-08-18"`

  - `"user-profiles-2026-09-04"`

  - `"advisor-tool-2026-03-01"`

  - `"managed-agents-2026-04-01"`

  - `"dreaming-2026-04-21"`

  - `"thinking-token-count-2026-05-13"`

  - `"server-side-fallback-2026-06-01"`

  - `"server-side-fallback-2026-07-01"`

  - `"fallback-credit-2026-06-01"`

  - `"fallback-credit-2026-07-01"`

  - `"agent-memory-2026-07-22"`

  - `"mid-conversation-tool-changes-2026-07-01"`

  - `"compact-2026-01-12"`

  - `"computer-use-2025-11-24"`

  - `"mcp-tunnels-2026-06-22"`

  - `"structured-outputs-2025-11-13"`

  - `"task-budgets-2026-03-13"`

  - `"thinking-display-updates-2026-08-18"`

  - `"mid-conversation-output-config-2026-07-01"`

  - `"thinking-binding-controls-2026-08-01"`

  - `"mid-conversation-system-clear-at-2026-08-21"`

  - `"compact-2026-09-04"`

  - `"inline-tools-2026-09-15"`

  - `"mcp-client-2026-09-15"`

  - `"ce-plugins-2026-09-01"`

  - `"spend-limit-reads-2026-09-26"`

  - `"telemetry-destinations-2026-08-11"`

  - `"webhooks-2026-10-07"`

  - `"admin-user-sign-out-2026-10-08"`

  - `"message-threads-2026-08-12"`

  - `"analytics-usage-cost-2026-08-24"`

  - `"experimental-claude-tag-2026-10-21"`

  - `"admin-ip-allowlist-2026-10-22"`

  - `"ce-claude-code-managed-settings-2026-10-06"`

  - `"ce-connectors-2026-09-16"`

  - `"ce-project-tags-2026-10-09"`

  - `"efs-2026-10-01"`

  - `"google-managed-data-controls-2026-09-01"`

  - `"mcp-client-2026-11-21"`

  - `"platform-efs-attestation-2026-11-05"`

  - `"resumption-2026-10-08"`

  - `"thinking-display-titles-2026-12-01"`

  - `"user-profiles-billing-2026-10-01"`

- `"anthropic-workspace-id": optional string`

  Selects the Workspace for this request. The value is a Workspace ID (for example, `wrkspc_011CZkZaBF1tNoB5wlCeusgy`).

  Required only for credentials that can act on more than one Workspace. A credential that belongs to a specific Workspace may omit this header; if it is sent, it must match that Workspace.
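
The header rules above can be sketched as a small function that always sends the required beta value and adds the Workspace header only when one is configured. The `vault_headers` helper and the `ANTHROPIC_WORKSPACE_ID` variable are hypothetical names, and the sketch assumes multiple beta values are sent as one comma-separated header.

```bash
# Hypothetical helper: print one request header per line.
# Any arguments are extra beta values appended after the required one.
vault_headers() {
  betas="managed-agents-2026-04-01"  # required while the endpoint is in beta
  for beta in "$@"; do
    betas="$betas,$beta"             # assumption: comma-separated list
  done

  printf 'anthropic-version: 2026-10-21\n'
  printf 'anthropic-beta: %s\n' "$betas"

  # ANTHROPIC_WORKSPACE_ID is a hypothetical variable; skip the header if unset.
  if [ -n "${ANTHROPIC_WORKSPACE_ID:-}" ]; then
    printf 'anthropic-workspace-id: %s\n' "$ANTHROPIC_WORKSPACE_ID"
  fi
}

ANTHROPIC_WORKSPACE_ID="wrkspc_011CZkZaBF1tNoB5wlCeusgy"
vault_headers
```

Written to a file, this output can be passed to curl 7.55.0 or later with `-H @headers.txt`, which adds one header per line.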

## Returns

- `BetaManagedAgentsDeletedVault object`

  Confirmation of a deleted vault.

  - `type: "vault_deleted"`

  - `vault_id: string`

    The unique ID of the deleted vault (`vlt_...`).

  - `id: string`

    **Deprecated**: Use `vault_id` instead; `id` always has the same value.

    The unique ID of the deleted vault (`vlt_...`).
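
One way to follow the deprecation note is to read `vault_id` first and fall back to `id` only when it is missing. In this sketch, `json_string` and `deleted_vault_id` are hypothetical helpers, and the `sed` extraction assumes a flat JSON object with unescaped string values like the one this endpoint returns.

```bash
# Hypothetical helper: print the first string value for key $1 from stdin.
# Assumption: flat JSON with no escaped quotes inside values.
json_string() {
  sed -n 's/.*"'"$1"'"[[:space:]]*:[[:space:]]*"\([^"]*\)".*/\1/p' | head -n 1
}

# Hypothetical helper: print the deleted vault's ID, or fail if the
# response is not a deletion confirmation.
deleted_vault_id() {
  body=$(cat)
  [ "$(printf '%s\n' "$body" | json_string type)" = "vault_deleted" ] || return 1

  deleted_id=$(printf '%s\n' "$body" | json_string vault_id)
  if [ -z "$deleted_id" ]; then
    # Fall back to the deprecated field only when vault_id is absent.
    deleted_id=$(printf '%s\n' "$body" | json_string id)
  fi
  printf '%s\n' "$deleted_id"
}

printf '%s\n' '{"id":"vlt_011CZkZDLs7fYzm1hXNPeRjv","type":"vault_deleted","vault_id":"vlt_011CZkZDLs7fYzm1hXNPeRjv"}' \
  | deleted_vault_id
# prints vlt_011CZkZDLs7fYzm1hXNPeRjv
```

Where `jq` is available, `jq -r '.vault_id // .id'` expresses the same fallback with a real JSON parser.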

## Example

```bash
# Requires VAULT_ID and ANTHROPIC_API_KEY to be set in the environment.
curl "https://api.anthropic.com/v1/vaults/$VAULT_ID" \
    -X DELETE \
    -H 'anthropic-version: 2026-10-21' \
    -H 'anthropic-beta: managed-agents-2026-04-01' \
    -H "Authorization: Bearer $ANTHROPIC_API_KEY"
```

### Response (200)

```json
{
  "id": "vlt_011CZkZDLs7fYzm1hXNPeRjv",
  "type": "vault_deleted",
  "vault_id": "vlt_011CZkZDLs7fYzm1hXNPeRjv"
}
```
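
By default, curl exits successfully even when the server returns an HTTP error status, so a script may want to check the status itself. The sketch below wraps the same request in a hypothetical `delete_vault` function and assumes that any status other than `200` should be treated as a failure.

```bash
# Hypothetical wrapper: delete the vault whose ID is $1.
# Prints the response body on success; reports the status and body otherwise.
delete_vault() {
  # -w appends the HTTP status code on its own line after the body.
  response=$(curl -sS -X DELETE \
    -w '\n%{http_code}' \
    -H 'anthropic-version: 2026-10-21' \
    -H 'anthropic-beta: managed-agents-2026-04-01' \
    -H "Authorization: Bearer ${ANTHROPIC_API_KEY:-}" \
    "https://api.anthropic.com/v1/vaults/$1") || return 1

  http_status=$(printf '%s\n' "$response" | tail -n 1)  # last line
  body=$(printf '%s\n' "$response" | sed '$d')          # everything before it

  # Assumption: 200 is the only status that counts as success.
  if [ "$http_status" = "200" ]; then
    printf '%s\n' "$body"
  else
    printf 'delete failed (HTTP %s): %s\n' "$http_status" "$body" >&2
    return 1
  fi
}
```

Call it as `delete_vault "$VAULT_ID"`; the non-zero return value lets `&&`, `||`, or `set -e` react to a failed deletion.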

## Example (Claude Platform on AWS)

```bash
# Signs the request with AWS Signature Version 4 (--aws-sigv4 needs curl 7.75.0 or later).
curl "https://aws-external-anthropic.$AWS_REGION.api.aws/v1/vaults/$VAULT_ID" \
    -X DELETE \
    -H 'anthropic-version: 2026-10-21' \
    -H 'anthropic-beta: managed-agents-2026-04-01' \
    --aws-sigv4 "aws:amz:$AWS_REGION:aws-external-anthropic" \
    --user "$AWS_ACCESS_KEY_ID:$AWS_SECRET_ACCESS_KEY" \
    -H "x-amz-security-token: $AWS_SESSION_TOKEN" \
    -H "anthropic-workspace-id: $ANTHROPIC_AWS_WORKSPACE_ID"
```
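
AWS issues a session token only with temporary credentials, so a script that also runs with long-lived keys may need to omit `x-amz-security-token`. This sketch assumes the endpoint accepts signed requests without that header in that case; `aws_delete_vault` is a hypothetical name.

```bash
# Hypothetical wrapper: delete the vault whose ID is $1 via Claude Platform on AWS.
aws_delete_vault() {
  vault_id=$1

  # Collect the curl arguments in the function's positional parameters.
  set -- -X DELETE \
    -H 'anthropic-version: 2026-10-21' \
    -H 'anthropic-beta: managed-agents-2026-04-01' \
    --aws-sigv4 "aws:amz:$AWS_REGION:aws-external-anthropic" \
    --user "$AWS_ACCESS_KEY_ID:$AWS_SECRET_ACCESS_KEY" \
    -H "anthropic-workspace-id: $ANTHROPIC_AWS_WORKSPACE_ID"

  # Assumption: the token header is needed only for temporary credentials.
  if [ -n "${AWS_SESSION_TOKEN:-}" ]; then
    set -- "$@" -H "x-amz-security-token: $AWS_SESSION_TOKEN"
  fi

  curl "$@" "https://aws-external-anthropic.$AWS_REGION.api.aws/v1/vaults/$vault_id"
}
```

Building the arguments with `set --` keeps each header value as a single argument, even when it contains spaces.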

## Example (Google Cloud, Anthropic managed)

```bash
# Authenticates with an access token from Google Cloud Application Default Credentials.
curl "https://claude.googleapis.com/v1/projects/$ANTHROPIC_GOOGLE_CLOUD_PROJECT/locations/global/workspaces/$ANTHROPIC_GOOGLE_CLOUD_WORKSPACE_ID/invoke/v1/vaults/$VAULT_ID" \
    -X DELETE \
    -H 'anthropic-version: 2026-10-21' \
    -H 'anthropic-beta: managed-agents-2026-04-01' \
    -H "Authorization: Bearer $(gcloud auth application-default print-access-token)"
```
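
All three examples share the `/v1/vaults/{vault_id}` path and differ in base URL and authentication. A script that targets more than one platform could select the URL as sketched here; the `vault_url` helper and the platform labels `anthropic`, `aws`, and `google` are hypothetical, while the base URLs come from the examples on this page.

```bash
# Hypothetical helper: print the delete URL for platform $1 and vault ID $2.
# The platform labels are illustrative names, not API values.
vault_url() {
  case "$1" in
    anthropic)
      base="https://api.anthropic.com"
      ;;
    aws)
      base="https://aws-external-anthropic.$AWS_REGION.api.aws"
      ;;
    google)
      # The project and Workspace are part of the URL on this platform.
      base="https://claude.googleapis.com/v1/projects/$ANTHROPIC_GOOGLE_CLOUD_PROJECT/locations/global/workspaces/$ANTHROPIC_GOOGLE_CLOUD_WORKSPACE_ID/invoke"
      ;;
    *)
      echo "unknown platform: $1" >&2
      return 1
      ;;
  esac
  printf '%s/v1/vaults/%s\n' "$base" "$2"
}

vault_url anthropic "vlt_011CZkZDLs7fYzm1hXNPeRjv"
# prints https://api.anthropic.com/v1/vaults/vlt_011CZkZDLs7fYzm1hXNPeRjv
```

The helper covers only the URL; each platform still needs its own authentication flags.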