---
title: Delete Bundle Credential
url: https://platform.claude.com/docs/en/api/beta/organization/claude_tag/bundles/credentials/delete
---

# Delete Bundle Credential

**DELETE** `/v1/organizations/claude_tag/bundles/{bundle_id}/credentials/{credential_id}`

Delete a credential and the host access it granted. Claude Tag stops sending the credential within about a minute. Deleting it does not revoke the secret at the service itself. You cannot undo a deletion.

## Path parameters

- `bundle_id: string`

  The Bundle's identifier, starting with `capp_`.

- `credential_id: string`

  The credential's identifier, starting with `apc_`.
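
Because a deletion cannot be undone, it can help to check both prefixes before building the request path, which also catches swapped arguments. The sketch below assumes that a prefix check is enough, since the rest of each identifier's format is not described here. The function name `credential_path` and the sample identifiers are hypothetical.

```bash
# Hypothetical helper: prints the request path if both identifiers
# carry the documented prefixes, and returns 1 otherwise.
# Assumption: only the prefix (plus at least one more character) is checked.
credential_path() {
  bundle_id=$1
  credential_id=$2

  case $bundle_id in
    capp_?*) ;;
    *) echo "bundle_id must start with capp_" >&2; return 1 ;;
  esac

  case $credential_id in
    apc_?*) ;;
    *) echo "credential_id must start with apc_" >&2; return 1 ;;
  esac

  printf '/v1/organizations/claude_tag/bundles/%s/credentials/%s\n' \
    "$bundle_id" "$credential_id"
}

# Hypothetical identifiers, for illustration only.
credential_path capp_example apc_example
```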

## Headers

- `"anthropic-version": optional string`

  The version of the Claude API you want to use.

  Read more about versioning and our version history [here](https://platform.claude.com/docs/en/api/versioning?sdk=http).

- `"anthropic-beta": optional array of AnthropicBeta`

  This endpoint is in beta: requests must send `experimental-claude-tag-2026-10-21` in this header.

  - `string`

  - `"computer-use-2024-10-22"`

  - `"computer-use-2025-01-24"`

  - `"output-128k-2025-02-19"`

  - `"mcp-client-2025-04-04"`

  - `"mcp-client-2025-11-20"`

  - `"dev-full-thinking-2025-05-14"`

  - `"interleaved-thinking-2025-05-14"`

  - `"code-execution-2025-05-22"`

  - `"context-1m-2025-08-07"`

  - `"context-management-2025-06-27"`

  - `"model-context-window-exceeded-2025-08-26"`

  - `"fast-mode-2026-02-01"`

  - `"output-300k-2026-03-24"`

  - `"user-profiles-2026-03-24"`

  - `"user-profiles-2026-08-18"`

  - `"user-profiles-2026-09-04"`

  - `"advisor-tool-2026-03-01"`

  - `"managed-agents-2026-04-01"`

  - `"dreaming-2026-04-21"`

  - `"thinking-token-count-2026-05-13"`

  - `"server-side-fallback-2026-06-01"`

  - `"server-side-fallback-2026-07-01"`

  - `"fallback-credit-2026-06-01"`

  - `"fallback-credit-2026-07-01"`

  - `"agent-memory-2026-07-22"`

  - `"mid-conversation-tool-changes-2026-07-01"`

  - `"compact-2026-01-12"`

  - `"computer-use-2025-11-24"`

  - `"mcp-tunnels-2026-06-22"`

  - `"structured-outputs-2025-11-13"`

  - `"task-budgets-2026-03-13"`

  - `"thinking-display-updates-2026-08-18"`

  - `"mid-conversation-output-config-2026-07-01"`

  - `"thinking-binding-controls-2026-08-01"`

  - `"mid-conversation-system-clear-at-2026-08-21"`

  - `"compact-2026-09-04"`

  - `"inline-tools-2026-09-15"`

  - `"mcp-client-2026-09-15"`

  - `"ce-plugins-2026-09-01"`

  - `"spend-limit-reads-2026-09-26"`

  - `"telemetry-destinations-2026-08-11"`

  - `"webhooks-2026-10-07"`

  - `"admin-user-sign-out-2026-10-08"`

  - `"message-threads-2026-08-12"`

  - `"analytics-usage-cost-2026-08-24"`

  - `"experimental-claude-tag-2026-10-21"`

  - `"admin-ip-allowlist-2026-10-22"`

  - `"ce-claude-code-managed-settings-2026-10-06"`

  - `"ce-connectors-2026-09-16"`

  - `"ce-project-tags-2026-10-09"`

  - `"efs-2026-10-01"`

  - `"google-managed-data-controls-2026-09-01"`

  - `"mcp-client-2026-11-21"`

  - `"platform-efs-attestation-2026-11-05"`

  - `"resumption-2026-10-08"`

  - `"thinking-display-titles-2026-12-01"`

  - `"user-profiles-billing-2026-10-01"`

## Returns

- `BetaClaudeTagDeletedBundleCredential object`

  Confirms that a credential was deleted.

  - `type: "bundle_credential_deleted"`

  - `bundle_credential_id: string`

    The identifier of the deleted credential.
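
A script can use both fields to confirm that the intended credential was deleted. The sketch below uses plain string matching rather than a JSON parser, and it assumes identifiers contain no whitespace or escaped characters. The function name `confirms_deletion` and the identifier `apc_example` are hypothetical.

```bash
# Hypothetical helper: returns 0 if the response body ($1) reports the
# deletion of the expected credential ($2), and 1 otherwise.
confirms_deletion() {
  # Assumption: identifiers contain no whitespace, so stripping it is safe.
  compact=$(printf '%s' "$1" | tr -d ' \t\r\n')

  case $compact in
    *'"type":"bundle_credential_deleted"'*) ;;
    *) return 1 ;;
  esac

  case $compact in
    *"\"bundle_credential_id\":\"$2\""*) ;;
    *) return 1 ;;
  esac

  return 0
}

# Sample body with a hypothetical identifier.
body='{"bundle_credential_id": "apc_example", "type": "bundle_credential_deleted"}'
if confirms_deletion "$body" apc_example; then
  echo "deleted"
fi
```

A dedicated JSON tool such as `jq` is more robust when it is available.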

## Errors

Any method can also return the general [HTTP errors](https://platform.claude.com/docs/en/api/errors?sdk=http).

Each code below is the value of `error.details.error_code` in the response body.

- `bundle_attachment_not_supported` (HTTP status 400)

  The Bundle has an attachment that this API cannot edit, so the Bundle can be changed only in claude.ai.

- `bundle_on_call` (HTTP status 400)

  This Bundle is managed in claude.ai and can't be changed through the API.

- `credential_read_only` (HTTP status 400)

  The credential is read-only through the API and must be changed in claude.ai.

- `api_key_scope_missing` (HTTP status 403)

  The API key lacks the scope the request needs: `read:claude_tag` for a read, `write:claude_tag` for a change.

- `claude_tag_credentials_not_enabled` (HTTP status 403)

  Bundle Credentials are not enabled for the organization. An organization owner can delete the credential in claude.ai.

- `claude_tag_writes_not_enabled` (HTTP status 403)

  Changes through the Claude Tag API are not enabled for the organization.

- `compliance_configuration_restricted` (HTTP status 403)

  The organization's compliance configuration does not let Claude Tag store anything new.

- `organization_level_scoped_api_key_required` (HTTP status 403)

  The credential used to authenticate the request is not a scoped API key bound at the organization level.

- `slack_channel_set_up_settings_conflict` (HTTP status 409)

  The request set up the channel, but something else then changed or removed it. None of the values in `settings` were stored.
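
These codes can be grouped by what the caller has to do next. The sketch below reads `error_code` from a response body and prints a suggested next step. The grouping and the wording of each suggestion are assumptions based on the descriptions in this section, the function name `next_step` is hypothetical, and the sample body is trimmed to the one documented field.

```bash
# Hypothetical helper: prints a suggested next step for an error body ($1).
next_step() {
  # Assumption: "error_code" appears once in the body, under error.details.
  code=$(printf '%s\n' "$1" |
    sed -n 's/.*"error_code"[[:space:]]*:[[:space:]]*"\([^"]*\)".*/\1/p')

  # Assumption: the groupings and suggestions are illustrative.
  case $code in
    bundle_attachment_not_supported|bundle_on_call|credential_read_only)
      echo "make this change in claude.ai" ;;
    claude_tag_credentials_not_enabled)
      echo "ask an organization owner to delete it in claude.ai" ;;
    api_key_scope_missing)
      echo "use an API key with the write:claude_tag scope" ;;
    organization_level_scoped_api_key_required)
      echo "use a scoped API key bound at the organization level" ;;
    claude_tag_writes_not_enabled|compliance_configuration_restricted)
      echo "review the organization's settings" ;;
    slack_channel_set_up_settings_conflict)
      echo "check the channel's current state before retrying" ;;
    *)
      echo "see the general HTTP errors" ;;
  esac
}

# Trimmed sample body: real responses may carry more fields.
next_step '{"error": {"details": {"error_code": "api_key_scope_missing"}}}'
```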

## Example

```bash
# Set BUNDLE_ID, CREDENTIAL_ID, and ANTHROPIC_API_KEY before running.
curl "https://api.anthropic.com/v1/organizations/claude_tag/bundles/$BUNDLE_ID/credentials/$CREDENTIAL_ID" \
    -X DELETE \
    -H 'anthropic-version: 2026-10-21' \
    -H 'anthropic-beta: experimental-claude-tag-2026-10-21' \
    -H "Authorization: Bearer $ANTHROPIC_API_KEY"
```

### Response (200)

```json
{
  "bundle_credential_id": "bundle_credential_id",
  "type": "bundle_credential_deleted"
}
```
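
By default, curl exits with status 0 even when the server answers with a 4xx code, so a script has to inspect the HTTP status itself. The sketch below wraps the same request and fails on anything other than 200. It assumes `ANTHROPIC_API_KEY` is set and treats 200 as the only success status; the function name `delete_bundle_credential` is hypothetical.

```bash
# Hypothetical wrapper: $1 is the Bundle ID, $2 is the credential ID.
# Prints the response body on success; prints the status and body to
# stderr and returns 1 on failure.
delete_bundle_credential() {
  # -w appends the HTTP status code on its own final line.
  response=$(curl -sS -X DELETE -w '\n%{http_code}' \
    "https://api.anthropic.com/v1/organizations/claude_tag/bundles/$1/credentials/$2" \
    -H 'anthropic-version: 2026-10-21' \
    -H 'anthropic-beta: experimental-claude-tag-2026-10-21' \
    -H "Authorization: Bearer $ANTHROPIC_API_KEY") || return 1

  # Split the output: the last line is the status, the rest is the body.
  http_status=$(printf '%s\n' "$response" | tail -n 1)
  response_body=$(printf '%s\n' "$response" | sed '$d')

  # Assumption: 200 is the only success status.
  if [ "$http_status" = "200" ]; then
    printf '%s\n' "$response_body"
  else
    printf 'HTTP %s: %s\n' "$http_status" "$response_body" >&2
    return 1
  fi
}
```

Call it as `delete_bundle_credential "$BUNDLE_ID" "$CREDENTIAL_ID"`. Keeping the body on failure preserves `error.details.error_code` for diagnosis.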