---
title: Delete Bundle Domain
url: https://platform.claude.com/docs/en/api/beta/organization/claude_tag/bundles/domains/delete
---

# Delete Bundle Domain

**DELETE** `/v1/organizations/claude_tag/bundles/{bundle_id}/domains/{domain_id}`

Delete a Bundle Domain. After deletion, requests that the Bundle Domain allowed or blocked are decided by whatever else covers them.

## Path parameters

- `bundle_id: string`

  The Bundle's identifier, starting with `capp_`.

- `domain_id: string`

  The Bundle Domain's identifier, starting with `apr_`.
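
Because each identifier has a fixed prefix, a client can catch swapped or mistyped arguments before it sends the request. This is a minimal sketch: `domain_path` is a hypothetical helper, and the identifiers in the example call are placeholders.

```bash
# Hypothetical helper: check both prefixes, then print the request path.
domain_path() {
  local bundle_id="$1"
  local domain_id="$2"

  # Require the prefix plus at least one more character.
  case $bundle_id in
    capp_?*) ;;
    *) echo 'bundle_id must start with capp_' >&2; return 1 ;;
  esac
  case $domain_id in
    apr_?*) ;;
    *) echo 'domain_id must start with apr_' >&2; return 1 ;;
  esac

  printf '/v1/organizations/claude_tag/bundles/%s/domains/%s\n' "$bundle_id" "$domain_id"
}

# Placeholder identifiers, not real ones.
domain_path capp_example apr_example
# prints /v1/organizations/claude_tag/bundles/capp_example/domains/apr_example
```

The check covers only the prefix; it does not confirm that either resource exists.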

## Headers

- `"anthropic-version": optional string`

  The version of the Claude API you want to use.

  For details, see [versioning and our version history](https://platform.claude.com/docs/en/api/versioning?sdk=http).

- `"anthropic-beta": optional array of AnthropicBeta`

  Although the header is typed as optional, this endpoint is in beta, so requests must include `experimental-claude-tag-2026-10-21` in it.

  - `string`

  - `"computer-use-2024-10-22"`

  - `"computer-use-2025-01-24"`

  - `"output-128k-2025-02-19"`

  - `"mcp-client-2025-04-04"`

  - `"mcp-client-2025-11-20"`

  - `"dev-full-thinking-2025-05-14"`

  - `"interleaved-thinking-2025-05-14"`

  - `"code-execution-2025-05-22"`

  - `"context-1m-2025-08-07"`

  - `"context-management-2025-06-27"`

  - `"model-context-window-exceeded-2025-08-26"`

  - `"fast-mode-2026-02-01"`

  - `"output-300k-2026-03-24"`

  - `"user-profiles-2026-03-24"`

  - `"user-profiles-2026-08-18"`

  - `"user-profiles-2026-09-04"`

  - `"advisor-tool-2026-03-01"`

  - `"managed-agents-2026-04-01"`

  - `"dreaming-2026-04-21"`

  - `"thinking-token-count-2026-05-13"`

  - `"server-side-fallback-2026-06-01"`

  - `"server-side-fallback-2026-07-01"`

  - `"fallback-credit-2026-06-01"`

  - `"fallback-credit-2026-07-01"`

  - `"agent-memory-2026-07-22"`

  - `"mid-conversation-tool-changes-2026-07-01"`

  - `"compact-2026-01-12"`

  - `"computer-use-2025-11-24"`

  - `"mcp-tunnels-2026-06-22"`

  - `"structured-outputs-2025-11-13"`

  - `"task-budgets-2026-03-13"`

  - `"thinking-display-updates-2026-08-18"`

  - `"mid-conversation-output-config-2026-07-01"`

  - `"thinking-binding-controls-2026-08-01"`

  - `"mid-conversation-system-clear-at-2026-08-21"`

  - `"compact-2026-09-04"`

  - `"inline-tools-2026-09-15"`

  - `"mcp-client-2026-09-15"`

  - `"ce-plugins-2026-09-01"`

  - `"spend-limit-reads-2026-09-26"`

  - `"telemetry-destinations-2026-08-11"`

  - `"webhooks-2026-10-07"`

  - `"admin-user-sign-out-2026-10-08"`

  - `"message-threads-2026-08-12"`

  - `"analytics-usage-cost-2026-08-24"`

  - `"experimental-claude-tag-2026-10-21"`

  - `"admin-ip-allowlist-2026-10-22"`

  - `"ce-claude-code-managed-settings-2026-10-06"`

  - `"ce-connectors-2026-09-16"`

  - `"ce-project-tags-2026-10-09"`

  - `"efs-2026-10-01"`

  - `"google-managed-data-controls-2026-09-01"`

  - `"mcp-client-2026-11-21"`

  - `"platform-efs-attestation-2026-11-05"`

  - `"resumption-2026-10-08"`

  - `"thinking-display-titles-2026-12-01"`

  - `"user-profiles-billing-2026-10-01"`
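
The `anthropic-beta` header takes an array, so the required value can be sent alongside others. A minimal sketch, assuming multiple values are joined with commas in one header; `beta_header` is a hypothetical helper, and the extra value in the second call is chosen only for illustration.

```bash
# Hypothetical helper: build the anthropic-beta header line.
# Assumption: multiple values are sent as one comma-separated list.
beta_header() {
  # Start with the value this endpoint requires so it is never omitted.
  local value='experimental-claude-tag-2026-10-21'
  local beta
  for beta in "$@"; do
    value="$value,$beta"
  done
  printf 'anthropic-beta: %s\n' "$value"
}

beta_header
# prints anthropic-beta: experimental-claude-tag-2026-10-21

beta_header webhooks-2026-10-07
# prints anthropic-beta: experimental-claude-tag-2026-10-21,webhooks-2026-10-07
```

Pass the result to curl with `-H "$(beta_header)"`.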

## Returns

- `BetaClaudeTagDeletedBundleDomain object`

  Confirms that a Bundle Domain was deleted.

  - `type: "bundle_domain_deleted"`

  - `bundle_domain_id: string`

    The identifier of the deleted Bundle Domain.
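
One way to use these two fields is to confirm that the response describes the deletion you asked for. A minimal sketch, assuming each key sits on the same line as its value and values contain no escaped quotes; `string_field` and `confirms_deletion` are hypothetical helpers, and `apr_example` is a placeholder.

```bash
# Hypothetical helper: print the string value of key $1 in the JSON text $2.
# Assumption: key and value share a line, and the value has no escaped quotes.
string_field() {
  printf '%s\n' "$2" |
    sed -n 's/.*"'"$1"'"[[:space:]]*:[[:space:]]*"\([^"]*\)".*/\1/p' |
    head -n 1
}

# Hypothetical helper: succeed only if body $1 confirms the deletion of ID $2.
confirms_deletion() {
  [ "$(string_field type "$1")" = 'bundle_domain_deleted' ] &&
    [ "$(string_field bundle_domain_id "$1")" = "$2" ]
}

# Placeholder response body.
body='{"bundle_domain_id": "apr_example", "type": "bundle_domain_deleted"}'
if confirms_deletion "$body" apr_example; then
  echo 'deleted' # prints deleted
fi
```

The `sed` extraction avoids extra dependencies; a JSON parser such as `jq` (for example, `jq -r '.type'`) is more robust where it is available.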

## Errors

Any method can also return the general [HTTP errors](https://platform.claude.com/docs/en/api/errors?sdk=http).

Each code below is the value of `error.details.error_code` in the response body.

- `bundle_attachment_not_supported` (HTTP status 400)

  The Bundle has an attachment that this API cannot edit, so the Bundle can be changed only in claude.ai.

- `bundle_on_call` (HTTP status 400)

  The Bundle is managed in claude.ai and cannot be changed through the API.

- `domain_read_only` (HTTP status 400)

  The Bundle Domain is read-only.

- `api_key_scope_missing` (HTTP status 403)

  The API key lacks the scope the request needs: `read:claude_tag` for a read, `write:claude_tag` for a change.

- `claude_tag_writes_not_enabled` (HTTP status 403)

  Changes through the Claude Tag API are not enabled for the organization.

- `compliance_configuration_restricted` (HTTP status 403)

  The organization's compliance configuration does not let Claude Tag store anything new.

- `organization_level_scoped_api_key_required` (HTTP status 403)

  The credential is not a scoped API key bound at the organization level.

- `slack_channel_set_up_settings_conflict` (HTTP status 409)

  The request set up the channel, but something else then changed or removed it. No part of `settings` was stored.
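
Several codes share an HTTP status, so a client needs `error.details.error_code` to tell them apart. A minimal sketch of branching on it: `error_code` and `next_step` are hypothetical helpers, the suggested actions are one reading of the descriptions above, and the sample body is trimmed to the one field the sketch reads.

```bash
# Hypothetical helper: read a response body on stdin and print its error code.
# Assumption: the "error_code" key shares a line with its value.
error_code() {
  sed -n 's/.*"error_code"[[:space:]]*:[[:space:]]*"\([^"]*\)".*/\1/p' | head -n 1
}

# Hypothetical helper: map an error code to a suggested action (illustrative only).
next_step() {
  case $1 in
    bundle_attachment_not_supported|bundle_on_call)
      echo 'change the Bundle in claude.ai' ;;
    domain_read_only)
      echo 'skip the read-only Bundle Domain' ;;
    api_key_scope_missing)
      echo 'use a key with write:claude_tag' ;;
    organization_level_scoped_api_key_required)
      echo 'use a scoped key bound at the organization level' ;;
    claude_tag_writes_not_enabled|compliance_configuration_restricted)
      echo 'review the organization configuration' ;;
    slack_channel_set_up_settings_conflict)
      echo 'check the channel before retrying' ;;
    *)
      # Unlisted or missing code: fall back to the HTTP status.
      echo 'handle as a general HTTP error' ;;
  esac
}

# Assumed sample body, trimmed to the path error.details.error_code.
body='{"error": {"details": {"error_code": "api_key_scope_missing"}}}'
next_step "$(printf '%s\n' "$body" | error_code)"
# prints use a key with write:claude_tag
```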

## Example

```bash
# Set BUNDLE_ID (capp_ prefix), DOMAIN_ID (apr_ prefix), and ANTHROPIC_API_KEY first.
curl "https://api.anthropic.com/v1/organizations/claude_tag/bundles/$BUNDLE_ID/domains/$DOMAIN_ID" \
    -X DELETE \
    -H 'anthropic-version: 2026-10-21' \
    -H 'anthropic-beta: experimental-claude-tag-2026-10-21' \
    -H "Authorization: Bearer $ANTHROPIC_API_KEY"
```
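
By default, curl exits successfully even when the server returns a 4xx status, so a script has to check the status itself. A minimal sketch that wraps the same request; `delete_bundle_domain` is a hypothetical helper that treats only HTTP 200 as success.

```bash
# Hypothetical helper: delete Bundle Domain $2 from Bundle $1.
# Prints the body on HTTP 200; otherwise reports to stderr and returns 1.
delete_bundle_domain() {
  local response http_status body

  # -w appends the HTTP status code on its own final line.
  response=$(curl -sS -X DELETE -w '\n%{http_code}' \
    -H 'anthropic-version: 2026-10-21' \
    -H 'anthropic-beta: experimental-claude-tag-2026-10-21' \
    -H "Authorization: Bearer $ANTHROPIC_API_KEY" \
    "https://api.anthropic.com/v1/organizations/claude_tag/bundles/$1/domains/$2") || return 1

  # Split the status (last line) from the body (everything before it).
  http_status=$(printf '%s\n' "$response" | tail -n 1)
  body=$(printf '%s\n' "$response" | sed '$d')

  if [ "$http_status" = 200 ]; then
    printf '%s\n' "$body"
  else
    printf 'HTTP %s: %s\n' "$http_status" "$body" >&2
    return 1
  fi
}
```

Call it as `delete_bundle_domain "$BUNDLE_ID" "$DOMAIN_ID"`. Capturing the status this way, rather than using `curl --fail`, keeps the error body available for inspection.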

### Response (200)

```json
{
  "bundle_domain_id": "bundle_domain_id",
  "type": "bundle_domain_deleted"
}
```