---
title: Delete Connector Request Block
url: https://platform.claude.com/docs/en/api/beta/organization/connector_request_blocks/delete
---

# Delete Connector Request Block

**DELETE** `/v1/organizations/connector_request_blocks/{directory_connector_id}`

Remove the organization's Connector Request Block for one directory connector so that
members can request the connector again.

Nothing else changes: members already waiting on the connector keep waiting, and the
connector is not enabled. The endpoint returns `404` when the connector is not blocked,
including when its block has already been removed.

**Accepted credentials:** an Admin API key with the `write:connector_requests` scope.

Every request must include the beta header `anthropic-beta: ce-connectors-2026-09-16`. A request without it returns `404`, exactly as if the endpoint did not exist.

The Connectors API is in beta and is available to Claude Enterprise organizations only. It is not available to Claude Platform (Claude Console) organizations, or to organizations with HIPAA readiness enabled.
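
A `404` can therefore mean either that the connector is not blocked or that the beta header is missing. The minimal sketch below always sends the header so that it can read `404` as "not blocked". The function name `unblock_connector` is hypothetical. The sketch assumes that `ANTHROPIC_API_KEY` holds an Admin API key with the required scope and that the organization has access to the Connectors API.

```bash
# Hypothetical helper: remove the block for one connector and report the outcome.
# Assumption: ANTHROPIC_API_KEY holds an Admin API key with write:connector_requests.
unblock_connector() {
  # Discard the body and capture only the HTTP status code.
  http_status=$(curl -s -o /dev/null -w '%{http_code}' -X DELETE \
    "https://api.anthropic.com/v1/organizations/connector_request_blocks/$1" \
    -H 'anthropic-version: 2026-10-21' \
    -H 'anthropic-beta: ce-connectors-2026-09-16' \
    -H "Authorization: Bearer $ANTHROPIC_API_KEY")

  case "$http_status" in
    200) echo "block removed" ;;
    # Assumption: with the beta header sent, 404 means there was no block to remove.
    404) echo "not blocked" ;;
    *) echo "unexpected status: $http_status" >&2; return 1 ;;
  esac
}
```

Treating `200` and `404` as success makes `unblock_connector "$DIRECTORY_CONNECTOR_ID"` safe to retry: a repeated call reports "not blocked" instead of failing.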

## Path parameters

- `directory_connector_id: string`

  ID of the connector's listing in the connector directory (prefixed `mcpd_`), the same ID as `directory_connector.id` on Connector Requests and Connector Request Blocks.
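
Checking the `mcpd_` prefix before sending the request can catch a different kind of ID passed by mistake. The sketch below builds the request URL only when the prefix matches. The function name `block_url` and the ID `mcpd_example` are hypothetical, and the check assumes nothing about the ID's format beyond the prefix.

```bash
# Hypothetical helper: print the endpoint URL for a directory connector ID.
block_url() {
  case "$1" in
    # Accept "mcpd_" followed by at least one character.
    mcpd_?*) echo "https://api.anthropic.com/v1/organizations/connector_request_blocks/$1" ;;
    *) echo "expected an ID prefixed mcpd_, got: $1" >&2; return 1 ;;
  esac
}

# mcpd_example is a placeholder, not a real connector ID.
block_url mcpd_example
```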

## Headers

- `"anthropic-beta": array of AnthropicBeta`

  This endpoint is in beta: requests must send `ce-connectors-2026-09-16` in this header.

  - `string`

  - `"computer-use-2024-10-22"`

  - `"computer-use-2025-01-24"`

  - `"output-128k-2025-02-19"`

  - `"mcp-client-2025-04-04"`

  - `"mcp-client-2025-11-20"`

  - `"dev-full-thinking-2025-05-14"`

  - `"interleaved-thinking-2025-05-14"`

  - `"code-execution-2025-05-22"`

  - `"context-1m-2025-08-07"`

  - `"context-management-2025-06-27"`

  - `"model-context-window-exceeded-2025-08-26"`

  - `"fast-mode-2026-02-01"`

  - `"output-300k-2026-03-24"`

  - `"user-profiles-2026-03-24"`

  - `"user-profiles-2026-08-18"`

  - `"user-profiles-2026-09-04"`

  - `"advisor-tool-2026-03-01"`

  - `"managed-agents-2026-04-01"`

  - `"dreaming-2026-04-21"`

  - `"thinking-token-count-2026-05-13"`

  - `"server-side-fallback-2026-06-01"`

  - `"server-side-fallback-2026-07-01"`

  - `"fallback-credit-2026-06-01"`

  - `"fallback-credit-2026-07-01"`

  - `"agent-memory-2026-07-22"`

  - `"mid-conversation-tool-changes-2026-07-01"`

  - `"compact-2026-01-12"`

  - `"computer-use-2025-11-24"`

  - `"mcp-tunnels-2026-06-22"`

  - `"structured-outputs-2025-11-13"`

  - `"task-budgets-2026-03-13"`

  - `"thinking-display-updates-2026-08-18"`

  - `"mid-conversation-output-config-2026-07-01"`

  - `"thinking-binding-controls-2026-08-01"`

  - `"mid-conversation-system-clear-at-2026-08-21"`

  - `"compact-2026-09-04"`

  - `"inline-tools-2026-09-15"`

  - `"mcp-client-2026-09-15"`

  - `"ce-plugins-2026-09-01"`

  - `"spend-limit-reads-2026-09-26"`

  - `"telemetry-destinations-2026-08-11"`

  - `"webhooks-2026-10-07"`

  - `"admin-user-sign-out-2026-10-08"`

  - `"message-threads-2026-08-12"`

  - `"analytics-usage-cost-2026-08-24"`

  - `"experimental-claude-tag-2026-10-21"`

  - `"admin-ip-allowlist-2026-10-22"`

  - `"ce-claude-code-managed-settings-2026-10-06"`

  - `"ce-connectors-2026-09-16"`

  - `"ce-project-tags-2026-10-09"`

  - `"efs-2026-10-01"`

  - `"google-managed-data-controls-2026-09-01"`

  - `"mcp-client-2026-11-21"`

  - `"platform-efs-attestation-2026-11-05"`

  - `"resumption-2026-10-08"`

  - `"thinking-display-titles-2026-12-01"`

  - `"user-profiles-billing-2026-10-01"`

## Returns

- `BetaDeletedConnectorRequestBlock object`

  - `type: "connector_request_block_deleted"`

    Object type. Always `connector_request_block_deleted`.

    default: connector_request_block_deleted

  - `directory_connector_id: string`

    The directory connector whose block was removed (prefixed `mcpd_`).
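
A client can use these two fields to confirm that the intended block was removed. The sketch below matches them with `grep` rather than a JSON parser. The function name `confirm_deleted` and the ID `mcpd_example` are hypothetical, and the check assumes the ID contains no regular-expression metacharacters.

```bash
# Hypothetical helper: succeed only if the body reports a deleted block for the given ID.
confirm_deleted() {
  body=$1
  expected_id=$2  # Assumption: no regex metacharacters in the ID.

  # The type field is always connector_request_block_deleted on success.
  printf '%s\n' "$body" |
    grep -Eq '"type"[[:space:]]*:[[:space:]]*"connector_request_block_deleted"' || return 1

  # The returned ID should match the one sent in the path.
  printf '%s\n' "$body" |
    grep -Eq "\"directory_connector_id\"[[:space:]]*:[[:space:]]*\"$expected_id\""
}

# Sample body with a placeholder ID.
response='{"directory_connector_id": "mcpd_example", "type": "connector_request_block_deleted"}'
if confirm_deleted "$response" mcpd_example; then
  echo "confirmed"
fi
```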

## Errors

In addition to the codes listed in this section, any method can return the general [HTTP errors](https://platform.claude.com/docs/en/api/errors?sdk=http).

Each code below is the value of `error.details.error_code` in the response body.

- `sandbox_egress_restricted` (HTTP status 403)

  The request came from a Claude sandbox with restricted network access, and such sandboxes are not allowed to make this request. Send it from outside the sandbox, or from a sandbox with unrestricted network access.
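
Branching on `error.details.error_code` lets a script tell this failure apart from other errors. The minimal sketch below extracts the code with `sed` to avoid extra dependencies. The function names `error_code` and `explain_error` are hypothetical, and the sample body is trimmed to the documented field, so a real error body is assumed to contain more.

```bash
# Hypothetical helper: print the error_code value from a JSON body on stdin.
# Assumption: "error_code" appears only once, under error.details.
error_code() {
  sed -n 's/.*"error_code"[[:space:]]*:[[:space:]]*"\([^"]*\)".*/\1/p'
}

# Hypothetical helper: turn an error body into a short next step.
explain_error() {
  case "$(printf '%s\n' "$1" | error_code)" in
    sandbox_egress_restricted) echo "retry from outside the restricted sandbox" ;;
    *) echo "see the general HTTP errors" ;;
  esac
}

# Sample body trimmed to the documented field.
explain_error '{"error": {"details": {"error_code": "sandbox_egress_restricted"}}}'
```

If `jq` is available, `jq -r '.error.details.error_code'` reads the same field with a real JSON parser and is more robust than pattern matching.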

## Example

```bash
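# DIRECTORY_CONNECTOR_ID: the connector's directory ID (prefixed mcpd_).
# ANTHROPIC_API_KEY: an Admin API key with the write:connector_requests scope.
curl "https://api.anthropic.com/v1/organizations/connector_request_blocks/$DIRECTORY_CONNECTOR_ID" \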
    -X DELETE \
    -H 'anthropic-version: 2026-10-21' \
    -H 'anthropic-beta: ce-connectors-2026-09-16' \
    -H "Authorization: Bearer $ANTHROPIC_API_KEY"
```

### Response (200)

```json
{
  "directory_connector_id": "directory_connector_id",
  "type": "connector_request_block_deleted"
}
```