---
title: Delete Environment
url: https://platform.claude.com/docs/en/api/beta/environments/delete
---

# Delete Environment

**DELETE** `/v1/environments/{environment_id}`

Delete an environment by ID. Returns a confirmation of the deletion.

## Path parameters

- `environment_id: string`

  The ID of the environment to delete.

## Headers

- `"anthropic-version": optional string`

  The version of the Claude API you want to use.

  Read more in the [versioning and version history documentation](https://platform.claude.com/docs/en/api/versioning?sdk=http).

- `"anthropic-beta": optional array of AnthropicBeta`

  Optional header that specifies one or more beta versions to use.

  - `string`

  - `"computer-use-2024-10-22"`

  - `"computer-use-2025-01-24"`

  - `"output-128k-2025-02-19"`

  - `"mcp-client-2025-04-04"`

  - `"mcp-client-2025-11-20"`

  - `"dev-full-thinking-2025-05-14"`

  - `"interleaved-thinking-2025-05-14"`

  - `"code-execution-2025-05-22"`

  - `"context-1m-2025-08-07"`

  - `"context-management-2025-06-27"`

  - `"model-context-window-exceeded-2025-08-26"`

  - `"fast-mode-2026-02-01"`

  - `"output-300k-2026-03-24"`

  - `"user-profiles-2026-03-24"`

  - `"user-profiles-2026-08-18"`

  - `"user-profiles-2026-09-04"`

  - `"advisor-tool-2026-03-01"`

  - `"managed-agents-2026-04-01"`

  - `"dreaming-2026-04-21"`

  - `"thinking-token-count-2026-05-13"`

  - `"server-side-fallback-2026-06-01"`

  - `"server-side-fallback-2026-07-01"`

  - `"fallback-credit-2026-06-01"`

  - `"fallback-credit-2026-07-01"`

  - `"agent-memory-2026-07-22"`

  - `"mid-conversation-tool-changes-2026-07-01"`

  - `"compact-2026-01-12"`

  - `"computer-use-2025-11-24"`

  - `"mcp-tunnels-2026-06-22"`

  - `"structured-outputs-2025-11-13"`

  - `"task-budgets-2026-03-13"`

  - `"thinking-display-updates-2026-08-18"`

  - `"mid-conversation-output-config-2026-07-01"`

  - `"thinking-binding-controls-2026-08-01"`

  - `"mid-conversation-system-clear-at-2026-08-21"`

  - `"compact-2026-09-04"`

  - `"inline-tools-2026-09-15"`

  - `"mcp-client-2026-09-15"`

  - `"ce-plugins-2026-09-01"`

  - `"spend-limit-reads-2026-09-26"`

  - `"telemetry-destinations-2026-08-11"`

  - `"webhooks-2026-10-07"`

  - `"admin-user-sign-out-2026-10-08"`

  - `"message-threads-2026-08-12"`

  - `"analytics-usage-cost-2026-08-24"`

  - `"experimental-claude-tag-2026-10-21"`

  - `"admin-ip-allowlist-2026-10-22"`

  - `"ce-claude-code-managed-settings-2026-10-06"`

  - `"ce-connectors-2026-09-16"`

  - `"ce-project-tags-2026-10-09"`

  - `"efs-2026-10-01"`

  - `"google-managed-data-controls-2026-09-01"`

  - `"mcp-client-2026-11-21"`

  - `"platform-efs-attestation-2026-11-05"`

  - `"resumption-2026-10-08"`

  - `"thinking-display-titles-2026-12-01"`

  - `"user-profiles-billing-2026-10-01"`

- `"anthropic-workspace-id": optional string`

  Optional header to select the Workspace for this request. The value is a Workspace ID (for example, `wrkspc_011CZkZaBF1tNoB5wlCeusgy`).

  This header is needed only for credentials that can act on more than one Workspace. A credential that belongs to a specific Workspace may omit it; if the header is sent, it must match that Workspace.
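
The header rules above can be sketched as a small helper that sends `anthropic-workspace-id` only when a Workspace ID is supplied. The function name `build_headers` is hypothetical, and the version and beta values are copied from the request examples on this page.

```bash
# Hypothetical helper: print one request header per line.
# $1 (optional): a Workspace ID, for credentials that span several Workspaces.
build_headers() {
  # Same version and beta values as this page's request examples.
  printf 'anthropic-version: %s\n' '2026-10-21'
  printf 'anthropic-beta: %s\n' 'managed-agents-2026-04-01'

  # Omit the Workspace header when no Workspace ID was given.
  if [ -n "${1:-}" ]; then
    printf 'anthropic-workspace-id: %s\n' "$1"
  fi
}

# Prints three header lines, ending with the Workspace header.
build_headers 'wrkspc_011CZkZaBF1tNoB5wlCeusgy'
```

With curl 7.55.0 or later, the output can be piped into a request with `-H @-`, which reads one header per line from standard input.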

## Returns

- `BetaEnvironmentDeleteResponse object`

  Response after deleting an environment.

  - `type: "environment_deleted"`

    The type of the response.

    default: `environment_deleted`

  - `environment_id: string`

    The ID of the deleted environment.

  - `id: string`

    **Deprecated**: Use `environment_id` instead; `id` always has the same value.

    The ID of the deleted environment.
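
As a minimal sketch, a caller might confirm a deletion by checking `type` and `environment_id`, ignoring the deprecated `id` field. The helpers `json_string_field` and `confirm_deleted` are hypothetical, and the `sed` extraction assumes a flat object whose string values contain no escaped quotes.

```bash
# Hypothetical helper: print the string value of field $1 from JSON on stdin.
# Assumption: flat object, no escaped quotes inside values.
json_string_field() {
  sed -n "s/.*\"$1\"[[:space:]]*:[[:space:]]*\"\([^\"]*\)\".*/\1/p"
}

# Hypothetical helper: succeed if response body $2 confirms deletion of ID $1.
confirm_deleted() {
  response_type=$(printf '%s\n' "$2" | json_string_field type)
  # Read environment_id rather than the deprecated id field.
  deleted_id=$(printf '%s\n' "$2" | json_string_field environment_id)
  [ "$response_type" = 'environment_deleted' ] && [ "$deleted_id" = "$1" ]
}

body='{"id":"env_011CZkZ9X2dpNyB7HsEFoRfW","environment_id":"env_011CZkZ9X2dpNyB7HsEFoRfW","type":"environment_deleted"}'
if confirm_deleted 'env_011CZkZ9X2dpNyB7HsEFoRfW' "$body"; then
  echo 'deletion confirmed'
fi
```

The `sed` approach keeps the sketch free of dependencies; a real JSON parser such as `jq` is more robust for production scripts.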

## Errors

Like any method, this one can return the general [HTTP errors](https://platform.claude.com/docs/en/api/errors?sdk=http) in addition to the specific codes listed here.

Each code below is the value of `error.details.error_code` in the response body.

- `claude_code_key_creator_not_member` (HTTP status 400)

  The API key belongs to the Claude Code workspace, and the user who created it is no longer a member of the organization or of that workspace.

- `organization_on_hold` (HTTP status 400)

  Anthropic has disabled the organization for trust and safety reasons. An organization disabled for any other reason, such as billing, does not receive this code. When present, `appeal_url` is the URL where the organization can appeal.
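
Because both codes above share HTTP status 400, a client has to branch on `error.details.error_code` to tell them apart. One possible sketch follows; `describe_error` and its messages are hypothetical, and the sample body is trimmed to the documented path, so real error bodies will likely carry more fields.

```bash
# Hypothetical helper: print a short description of error response body $1.
describe_error() {
  # Assumption: "error_code" appears once in the body, at error.details.error_code.
  error_code=$(printf '%s\n' "$1" |
    sed -n 's/.*"error_code"[[:space:]]*:[[:space:]]*"\([^"]*\)".*/\1/p')

  case "$error_code" in
    claude_code_key_creator_not_member)
      echo 'key creator is no longer a member of the organization or workspace' ;;
    organization_on_hold)
      echo 'organization on hold; check appeal_url if present' ;;
    *)
      # Missing or unlisted code: defer to general HTTP error handling.
      echo 'unrecognized error; see the general HTTP errors' ;;
  esac
}

# Assumption: a trimmed body containing only the documented path.
describe_error '{"error":{"details":{"error_code":"organization_on_hold"}}}'
```

The default branch matters because general HTTP errors are not guaranteed to use either of these codes.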

## Example

```bash
# Requires ENVIRONMENT_ID and ANTHROPIC_API_KEY to be set in the shell.
curl "https://api.anthropic.com/v1/environments/$ENVIRONMENT_ID" \
    -X DELETE \
    -H 'anthropic-version: 2026-10-21' \
    -H 'anthropic-beta: managed-agents-2026-04-01' \
    -H "Authorization: Bearer $ANTHROPIC_API_KEY"
```

### Response (200)

```json
{
  "id": "env_011CZkZ9X2dpNyB7HsEFoRfW",
  "environment_id": "env_011CZkZ9X2dpNyB7HsEFoRfW",
  "type": "environment_deleted"
}
```
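
By default, `curl` exits successfully even when the server responds with an HTTP error status, so a script may want to check the status itself. This is a sketch that wraps the request above; the `delete_environment` function is hypothetical, and it assumes that 200 is the only success status.

```bash
# Hypothetical helper: delete environment $1, print the response body,
# and return success only on HTTP 200 (assumed to be the only success status).
delete_environment() {
  body_file=$(mktemp)

  # -o stores the body; -w prints only the status code to stdout.
  # Fall back to 000 if curl itself fails (for example, a network error).
  http_status=$(curl -sS -o "$body_file" -w '%{http_code}' \
    -X DELETE "https://api.anthropic.com/v1/environments/$1" \
    -H 'anthropic-version: 2026-10-21' \
    -H 'anthropic-beta: managed-agents-2026-04-01' \
    -H "Authorization: Bearer $ANTHROPIC_API_KEY") || http_status=000

  cat "$body_file"
  rm -f "$body_file"
  [ "$http_status" = '200' ]
}
```

For example, `delete_environment "$ENVIRONMENT_ID" || echo 'delete failed' >&2` prints the response body in either case, so any error code stays visible.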

## Example (Claude Platform on AWS)

```bash
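# Signs the request with AWS Signature Version 4 (--aws-sigv4 needs curl 7.75.0 or later).
# The x-amz-security-token header carries the session token for temporary AWS credentials.
curl "https://aws-external-anthropic.$AWS_REGION.api.aws/v1/environments/$ENVIRONMENT_ID" \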
    -X DELETE \
    -H 'anthropic-version: 2026-10-21' \
    -H 'anthropic-beta: managed-agents-2026-04-01' \
    --aws-sigv4 "aws:amz:$AWS_REGION:aws-external-anthropic" \
    --user "$AWS_ACCESS_KEY_ID:$AWS_SECRET_ACCESS_KEY" \
    -H "x-amz-security-token: $AWS_SESSION_TOKEN" \
    -H "anthropic-workspace-id: $ANTHROPIC_AWS_WORKSPACE_ID"
```

## Example (Google Cloud, Anthropic managed)

```bash
# Authenticates with an access token from gcloud Application Default Credentials.
curl "https://claude.googleapis.com/v1/projects/$ANTHROPIC_GOOGLE_CLOUD_PROJECT/locations/global/workspaces/$ANTHROPIC_GOOGLE_CLOUD_WORKSPACE_ID/invoke/v1/environments/$ENVIRONMENT_ID" \
    -X DELETE \
    -H 'anthropic-version: 2026-10-21' \
    -H 'anthropic-beta: managed-agents-2026-04-01' \
    -H "Authorization: Bearer $(gcloud auth application-default print-access-token)"
```