---
title: Delete External Key
url: https://platform.claude.com/docs/en/api/beta/organization/external_keys/delete
---

# Delete External Key

**DELETE** `/v1/organizations/external_keys/{external_key_id}`

Delete an External Key configuration.

The request is rejected if any workspace still references the configuration.

## Path parameters

- `external_key_id: string`

  ID of the External Key to delete.

  maxLength: 2048
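
A minimal sketch of checking the ID on the client before building the request path. The helper name `delete_key_path` is hypothetical, and the sketch assumes the ID contains only URL-safe characters, so it does no percent-encoding.

```bash
# Hypothetical helper: print the request path for a key ID.
# Fails if the ID is empty or longer than the documented maxLength (2048).
delete_key_path() {
  local id="$1"
  if [ -z "$id" ] || [ "${#id}" -gt 2048 ]; then
    echo "external_key_id must be 1 to 2048 characters long" >&2
    return 1
  fi
  # Assumption: the ID is URL-safe, so it is inserted without encoding.
  printf '/v1/organizations/external_keys/%s\n' "$id"
}

delete_key_path "ekey_01AbCdEfGhIjKlMnOpQrStUv"
# prints /v1/organizations/external_keys/ekey_01AbCdEfGhIjKlMnOpQrStUv
```

Rejecting an empty ID guards against an unset shell variable, which would otherwise produce a path with no ID segment.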

## Headers

- `"anthropic-version": optional string`

  The version of the Claude API you want to use.

  For details, see [versioning and version history](https://platform.claude.com/docs/en/api/versioning?sdk=http).

## Returns

- `type: "external_key_deleted"`

  default: external_key_deleted

- `external_key_id: string`

  ID of the deleted External Key.

- `id: string`

  **Deprecated**: Use `external_key_id` instead; `id` always has the same value.

  ID of the deleted External Key.
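
One possible way to read these fields is to confirm `type` first, then take `external_key_id` rather than the deprecated `id`. The helpers `json_field` and `deleted_key_id` are hypothetical, and the `sed` pattern assumes a flat JSON object whose string values contain no escaped quotes.

```bash
# Hypothetical helper: print the string value of key $1 from JSON text $2.
# Assumption: flat object, no escaped quotes inside values.
json_field() {
  printf '%s' "$2" | tr -d '\n' |
    sed -n "s/.*\"$1\"[[:space:]]*:[[:space:]]*\"\([^\"]*\)\".*/\1/p"
}

# Hypothetical helper: print the deleted key's ID, or fail if the body
# is not a deletion confirmation.
deleted_key_id() {
  [ "$(json_field type "$1")" = "external_key_deleted" ] || return 1
  json_field external_key_id "$1"
}

body='{
  "id": "ekey_01AbCdEfGhIjKlMnOpQrStUv",
  "external_key_id": "ekey_01AbCdEfGhIjKlMnOpQrStUv",
  "type": "external_key_deleted"
}'

echo "Deleted $(deleted_key_id "$body")"
# prints Deleted ekey_01AbCdEfGhIjKlMnOpQrStUv
```

The sketch uses `sed` only to avoid extra dependencies. Where `jq` is installed, `jq -r '.external_key_id'` is the sturdier choice because it parses the JSON properly.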

## Errors

Each code below is the value of `error.details.error_code` in the response body. Like any method, this one can also return the general [HTTP errors](https://platform.claude.com/docs/en/api/errors?sdk=http).

- `external_key_in_workspace_policy` (HTTP status 400)

  The External Key can't be deleted or reconfigured while the organization's Workspace Policy lists it as an allowed key.

- `sandbox_egress_restricted` (HTTP status 403)

  The request came from a Claude sandbox with restricted network access, which is not allowed to call this method. Send the request from outside the sandbox, or from a sandbox with unrestricted network access.
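
The two codes above can be mapped to a suggested next step, as in this minimal sketch. The helper name `explain_delete_error` and its messages are hypothetical, and the sample body is an assumed, trimmed shape that contains only the documented `error.details.error_code` path.

```bash
# Hypothetical helper: print a suggested next step for an error body ($1).
explain_delete_error() {
  local code
  # Assumption: "error_code" appears at most once in the body.
  code=$(printf '%s' "$1" | tr -d '\n' |
    sed -n 's/.*"error_code"[[:space:]]*:[[:space:]]*"\([^"]*\)".*/\1/p')

  case "$code" in
    external_key_in_workspace_policy)
      echo "Remove the key from the Workspace Policy's allowed keys, then retry." ;;
    sandbox_egress_restricted)
      echo "Retry from outside the sandbox or from an unrestricted sandbox." ;;
    *)
      echo "Unrecognized error code; see the general HTTP errors." ;;
  esac
}

# Assumed, trimmed error body: a real response may carry more fields.
explain_delete_error '{"error": {"details": {"error_code": "sandbox_egress_restricted"}}}'
# prints Retry from outside the sandbox or from an unrestricted sandbox.
```

Branching on `error_code` rather than on the HTTP status alone keeps these cases apart from general errors that may share a 400 or 403 status.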

## Example

```bash
# Requires EXTERNAL_KEY_ID and ANTHROPIC_API_KEY to be set.
curl "https://api.anthropic.com/v1/organizations/external_keys/$EXTERNAL_KEY_ID" \
    -X DELETE \
    -H 'anthropic-version: 2026-10-21' \
    -H "Authorization: Bearer $ANTHROPIC_API_KEY"
```

### Response (200)

```json
{
  "id": "ekey_01AbCdEfGhIjKlMnOpQrStUv",
  "external_key_id": "ekey_01AbCdEfGhIjKlMnOpQrStUv",
  "type": "external_key_deleted"
}
```
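
By default, `curl` exits with status 0 even when the server returns an HTTP error, so a script needs to check the status code itself. This sketch wraps the request above in a hypothetical `delete_external_key` function; its return codes are an assumption chosen for illustration.

```bash
# Hypothetical wrapper around the DELETE request for key ID $1.
# Assumed return codes: 0 = deleted, 1 = HTTP error, 2 = curl failed.
delete_external_key() {
  local response status body
  # -w appends the HTTP status code on its own final line.
  response=$(curl -sS "https://api.anthropic.com/v1/organizations/external_keys/$1" \
      -X DELETE \
      -H 'anthropic-version: 2026-10-21' \
      -H "Authorization: Bearer $ANTHROPIC_API_KEY" \
      -w '\n%{http_code}') || return 2

  status=$(printf '%s\n' "$response" | tail -n 1)  # last line: status code
  body=$(printf '%s\n' "$response" | sed '$d')     # everything before it

  if [ "$status" = "200" ]; then
    printf '%s\n' "$body"
  else
    printf 'HTTP %s: %s\n' "$status" "$body" >&2
    return 1
  fi
}
```

Call it as `delete_external_key "$EXTERNAL_KEY_ID"`. The response body goes to standard output on success and to standard error on an HTTP error, so the error details remain visible.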

## Example (Claude Platform on AWS)

```bash
# Signs the request with AWS Signature Version 4 (--aws-sigv4 needs curl 7.75.0 or later).
curl "https://aws-external-anthropic.$AWS_REGION.api.aws/v1/organizations/external_keys/$EXTERNAL_KEY_ID" \
    -X DELETE \
    -H 'anthropic-version: 2026-10-21' \
    --aws-sigv4 "aws:amz:$AWS_REGION:aws-external-anthropic" \
    --user "$AWS_ACCESS_KEY_ID:$AWS_SECRET_ACCESS_KEY" \
    -H "x-amz-security-token: $AWS_SESSION_TOKEN" \
    -H "anthropic-workspace-id: $ANTHROPIC_AWS_WORKSPACE_ID"
```

## Example (Google Cloud, Anthropic managed)

```bash
# Authenticates with an access token from Application Default Credentials.
curl "https://claude.googleapis.com/v1/projects/$ANTHROPIC_GOOGLE_CLOUD_PROJECT/locations/global/claudeOrganization/invoke/v1/organizations/external_keys/$EXTERNAL_KEY_ID" \
    -X DELETE \
    -H 'anthropic-version: 2026-10-21' \
    -H "Authorization: Bearer $(gcloud auth application-default print-access-token)"
```
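
All three examples end in the same path and differ in the URL prefix and authentication. A minimal sketch of selecting the prefix follows, using the URLs shown above; the helper `delete_key_url` and the labels `anthropic`, `aws`, and `gcp` are hypothetical.

```bash
# Hypothetical helper: print the full URL for platform $1 and key ID $2.
# The platform labels are illustrative, not API values.
delete_key_url() {
  local base
  case "$1" in
    anthropic)
      base="https://api.anthropic.com" ;;
    aws)
      base="https://aws-external-anthropic.$AWS_REGION.api.aws" ;;
    gcp)
      base="https://claude.googleapis.com/v1/projects/$ANTHROPIC_GOOGLE_CLOUD_PROJECT/locations/global/claudeOrganization/invoke" ;;
    *)
      echo "unknown platform: $1" >&2
      return 1 ;;
  esac
  printf '%s/v1/organizations/external_keys/%s\n' "$base" "$2"
}

delete_key_url anthropic "ekey_01AbCdEfGhIjKlMnOpQrStUv"
# prints https://api.anthropic.com/v1/organizations/external_keys/ekey_01AbCdEfGhIjKlMnOpQrStUv
```

The helper builds only the URL. Each platform still needs the authentication options from its own example.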