---
title: Delete External Storage
url: https://platform.claude.com/docs/en/api/beta/organization/external_storage/delete
---

# Delete External Storage

**DELETE** `/v1/organizations/external_storage/{external_storage_id}`

Deletes an External Storage. Storage that is pending configuration, available, or active
but never attached is deleted immediately, unless an Enterprise Frontier Safeguards workspace
policy lists it. In every other case the request returns a 400 whose message says what to do
next. For `draining` storage, that 400 can mean this request started a removal that can't be
undone. To check, get the storage: if `status.removal_started` is `true`, send the delete
again later to finish the removal.
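
The delete-then-check flow can be sketched as a pair of shell functions. This is a minimal sketch, not an official client. The names `storage_request` and `delete_storage` are hypothetical. It assumes that getting the storage is a `GET` on the same path, and it matches `removal_started` with `grep` instead of parsing the JSON.

```bash
# Hypothetical helper: send one request and print the response body,
# followed by the HTTP status code on the last line.
storage_request() {
  curl -sS -X "$1" -w '\n%{http_code}' \
    "https://api.anthropic.com/v1/organizations/external_storage/$2" \
    -H 'anthropic-version: 2026-10-21' \
    -H 'anthropic-beta: efs-2026-10-01' \
    -H "Authorization: Bearer $ANTHROPIC_API_KEY"
}

# Hypothetical helper: print "deleted", "retry later", or "blocked".
delete_storage() {
  local response http_code storage
  response=$(storage_request DELETE "$1") || return 1
  http_code=$(printf '%s\n' "$response" | tail -n 1)

  if [ "$http_code" = 200 ]; then
    echo "deleted"
    return 0
  fi

  if [ "$http_code" = 400 ]; then
    # Assumption: a GET on the same path returns the storage and its status.
    storage=$(storage_request GET "$1") || return 1
    if printf '%s\n' "$storage" |
      grep -Eq '"removal_started"[[:space:]]*:[[:space:]]*true'; then
      echo "retry later"
      return 0
    fi
  fi

  # Any other outcome: show the error body (all but the status line) on stderr.
  printf '%s\n' "$response" | sed '$d' >&2
  echo "blocked"
  return 1
}
```

Call it as `delete_storage "$EXTERNAL_STORAGE_ID"`. It reports `retry later` instead of looping, so the caller decides when to send the follow-up delete.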

## Path parameters

- `external_storage_id: string`

  The External Storage ID, which starts with `estrg_`. On Claude Platform on AWS, storage whose `provider_config.type` is `aws` uses its bucket ARN as its ID instead: `arn:<partition>:s3:::<bucket_name>`, where `<partition>` is the partition of the bucket's region.
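
A client can build the ARN form and tell the two ID formats apart before sending a request. The sketch below uses hypothetical helper names (`storage_arn`, `storage_id_kind`) and a placeholder bucket, `example-bucket`. It checks only the shape of the ID, not whether the storage exists.

```bash
# Hypothetical helper: build a bucket ARN from a partition and a bucket name.
storage_arn() {
  printf 'arn:%s:s3:::%s\n' "$1" "$2"
}

# Hypothetical helper: print "estrg", "arn", or "invalid" based on the ID's shape.
storage_id_kind() {
  case "$1" in
    estrg_?*)       echo "estrg" ;;
    arn:?*:s3:::?*) echo "arn" ;;
    *)              echo "invalid"; return 1 ;;
  esac
}

# "aws" is the partition for standard AWS regions; the bucket name is a placeholder.
storage_arn aws example-bucket                        # arn:aws:s3:::example-bucket
storage_id_kind "$(storage_arn aws example-bucket)"   # arn
storage_id_kind estrg_01SDCCSbTxrXDpWc1phhtcfK        # estrg
```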

## Headers

- `"anthropic-version": optional string`

  The version of the Claude API you want to use.

  Read more about [versioning and our version history](https://platform.claude.com/docs/en/api/versioning?sdk=http).

- `"anthropic-beta": array of AnthropicBeta`

  This endpoint is in beta: requests must send `efs-2026-10-01` in this header.

  - `string`

  - `"computer-use-2024-10-22"`

  - `"computer-use-2025-01-24"`

  - `"output-128k-2025-02-19"`

  - `"mcp-client-2025-04-04"`

  - `"mcp-client-2025-11-20"`

  - `"dev-full-thinking-2025-05-14"`

  - `"interleaved-thinking-2025-05-14"`

  - `"code-execution-2025-05-22"`

  - `"context-1m-2025-08-07"`

  - `"context-management-2025-06-27"`

  - `"model-context-window-exceeded-2025-08-26"`

  - `"fast-mode-2026-02-01"`

  - `"output-300k-2026-03-24"`

  - `"user-profiles-2026-03-24"`

  - `"user-profiles-2026-08-18"`

  - `"user-profiles-2026-09-04"`

  - `"advisor-tool-2026-03-01"`

  - `"managed-agents-2026-04-01"`

  - `"dreaming-2026-04-21"`

  - `"thinking-token-count-2026-05-13"`

  - `"server-side-fallback-2026-06-01"`

  - `"server-side-fallback-2026-07-01"`

  - `"fallback-credit-2026-06-01"`

  - `"fallback-credit-2026-07-01"`

  - `"agent-memory-2026-07-22"`

  - `"mid-conversation-tool-changes-2026-07-01"`

  - `"compact-2026-01-12"`

  - `"computer-use-2025-11-24"`

  - `"mcp-tunnels-2026-06-22"`

  - `"structured-outputs-2025-11-13"`

  - `"task-budgets-2026-03-13"`

  - `"thinking-display-updates-2026-08-18"`

  - `"mid-conversation-output-config-2026-07-01"`

  - `"thinking-binding-controls-2026-08-01"`

  - `"mid-conversation-system-clear-at-2026-08-21"`

  - `"compact-2026-09-04"`

  - `"inline-tools-2026-09-15"`

  - `"mcp-client-2026-09-15"`

  - `"ce-plugins-2026-09-01"`

  - `"spend-limit-reads-2026-09-26"`

  - `"telemetry-destinations-2026-08-11"`

  - `"webhooks-2026-10-07"`

  - `"admin-user-sign-out-2026-10-08"`

  - `"message-threads-2026-08-12"`

  - `"analytics-usage-cost-2026-08-24"`

  - `"experimental-claude-tag-2026-10-21"`

  - `"admin-ip-allowlist-2026-10-22"`

  - `"ce-claude-code-managed-settings-2026-10-06"`

  - `"ce-connectors-2026-09-16"`

  - `"ce-project-tags-2026-10-09"`

  - `"efs-2026-10-01"`

  - `"google-managed-data-controls-2026-09-01"`

  - `"mcp-client-2026-11-21"`

  - `"platform-efs-attestation-2026-11-05"`

  - `"resumption-2026-10-08"`

  - `"thinking-display-titles-2026-12-01"`

  - `"user-profiles-billing-2026-10-01"`
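
Because `anthropic-beta` is an array and `efs-2026-10-01` is required, it can help to build the header in one place. This sketch assumes that multiple values are sent as a comma-separated list in a single header; the name `beta_header` is hypothetical.

```bash
# Hypothetical helper: print an anthropic-beta header that always includes
# the required value, followed by any extra values passed as arguments.
beta_header() {
  local required="efs-2026-10-01"
  local value="$required"
  local beta
  for beta in "$@"; do
    # Skip the required value so it never appears twice.
    if [ "$beta" != "$required" ]; then
      # Assumption: values are joined with commas.
      value="$value,$beta"
    fi
  done
  printf 'anthropic-beta: %s\n' "$value"
}

beta_header   # anthropic-beta: efs-2026-10-01
```

Pass the result to curl as `-H "$(beta_header)"`.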

## Returns

- `BetaDeletedExternalStorage object`

  - `type: "external_storage_deleted"`

    default: external_storage_deleted

  - `external_storage_id: string`

    The External Storage ID, which starts with `estrg_`. On Claude Platform on AWS, storage whose `provider_config.type` is `aws` uses its bucket ARN as its ID instead: `arn:<partition>:s3:::<bucket_name>`, where `<partition>` is the partition of the bucket's region.

  - `id: string`

    **Deprecated**: Use `external_storage_id` instead; `id` always has the same value.

    The External Storage ID, which starts with `estrg_`. On Claude Platform on AWS, storage whose `provider_config.type` is `aws` uses its bucket ARN as its ID instead: `arn:<partition>:s3:::<bucket_name>`, where `<partition>` is the partition of the bucket's region.
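
To confirm a deletion, a script can check `type` and then read `external_storage_id`, ignoring the deprecated `id`. In this minimal sketch the name `deleted_storage_id` is hypothetical, and pattern matching with `grep` and `sed` stands in for a real JSON parser.

```bash
# Hypothetical helper: print external_storage_id from a successful delete
# response, or return 1 if the body is not a deletion confirmation.
deleted_storage_id() {
  printf '%s\n' "$1" |
    grep -Eq '"type"[[:space:]]*:[[:space:]]*"external_storage_deleted"' || return 1
  # Assumption: the key and its value appear on the same line.
  printf '%s\n' "$1" |
    sed -n 's/.*"external_storage_id"[[:space:]]*:[[:space:]]*"\([^"]*\)".*/\1/p'
}

body='{
  "id": "estrg_01SDCCSbTxrXDpWc1phhtcfK",
  "external_storage_id": "estrg_01SDCCSbTxrXDpWc1phhtcfK",
  "type": "external_storage_deleted"
}'
deleted_storage_id "$body"   # estrg_01SDCCSbTxrXDpWc1phhtcfK
```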

## Errors

Any method can also return the general [HTTP errors](https://platform.claude.com/docs/en/api/errors?sdk=http).

Each code below is the value of `error.details.error_code` in the response body.

- `external_storage_in_use` (HTTP status 400)

  The External Storage is `active` or `draining`, so this request didn't delete it. The error message says what to do next. For `draining` storage, this request may have started a removal that can't be undone: get the storage and check `status.removal_started`.

- `external_storage_in_workspace_policy` (HTTP status 400)

  The External Storage can't be deleted while an Enterprise Frontier Safeguards workspace policy lists it as allowed storage.

- `invalid_storage_arn` (HTTP status 400)

  On Claude Platform on AWS, the External Storage ID in the request is neither a bucket ARN nor an `estrg_` ID, or it is the `estrg_` ID of AWS storage. Identify AWS storage by its bucket ARN, `arn:<partition>:s3:::<bucket_name>`, which responses return as its `id`.

- `sandbox_egress_restricted` (HTTP status 403)

  The request came from a Claude sandbox with restricted network access, which can't call this endpoint. Send it from outside the sandbox, or from a sandbox with unrestricted network access.
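
These codes lend themselves to a simple dispatch on `error.details.error_code`. The sketch below maps each one to a suggested next step. The name `next_step`, the wording of each suggestion, and the trimmed sample body are assumptions for illustration, and `sed` stands in for a real JSON parser.

```bash
# Hypothetical helper: print a suggested next step for an error response body.
next_step() {
  local code
  # Assumption: "error_code" appears once, on the same line as its value.
  code=$(printf '%s\n' "$1" |
    sed -n 's/.*"error_code"[[:space:]]*:[[:space:]]*"\([^"]*\)".*/\1/p')

  case "$code" in
    external_storage_in_use)
      echo "read the message; if draining, check status.removal_started" ;;
    external_storage_in_workspace_policy)
      echo "remove the storage from the workspace policy first" ;;
    invalid_storage_arn)
      echo "retry with the bucket ARN" ;;
    sandbox_egress_restricted)
      echo "retry from outside the restricted sandbox" ;;
    *)
      # No endpoint-specific code: fall back to general HTTP error handling.
      echo "handle as a general HTTP error" ;;
  esac
}

# Hypothetical sample, trimmed to the one field the helper reads.
next_step '{"error": {"details": {"error_code": "invalid_storage_arn"}}}'   # retry with the bucket ARN
```

Branching on `error_code` rather than on the HTTP status matters here because three of the four codes share status 400.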

## Example

```bash
# Requires EXTERNAL_STORAGE_ID and ANTHROPIC_API_KEY to be set.
curl "https://api.anthropic.com/v1/organizations/external_storage/$EXTERNAL_STORAGE_ID" \
    -X DELETE \
    -H 'anthropic-version: 2026-10-21' \
    -H 'anthropic-beta: efs-2026-10-01' \
    -H "Authorization: Bearer $ANTHROPIC_API_KEY"
```

### Response (200)

```json
{
  "id": "estrg_01SDCCSbTxrXDpWc1phhtcfK",
  "external_storage_id": "estrg_01SDCCSbTxrXDpWc1phhtcfK",
  "type": "external_storage_deleted"
}
```

## Example (Claude Platform on AWS)

```bash
# Signs the request with AWS SigV4. For AWS storage, EXTERNAL_STORAGE_ID is the bucket ARN.
curl "https://aws-external-anthropic.$AWS_REGION.api.aws/v1/organizations/external_storage/$EXTERNAL_STORAGE_ID" \
    -X DELETE \
    -H 'anthropic-version: 2026-10-21' \
    -H 'anthropic-beta: efs-2026-10-01' \
    --aws-sigv4 "aws:amz:$AWS_REGION:aws-external-anthropic" \
    --user "$AWS_ACCESS_KEY_ID:$AWS_SECRET_ACCESS_KEY" \
    -H "x-amz-security-token: $AWS_SESSION_TOKEN" \
    -H "anthropic-workspace-id: $ANTHROPIC_AWS_WORKSPACE_ID"
```
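
For AWS storage, the same request can be wrapped so the bucket ARN is built from its parts. This is a sketch under two assumptions: the ARN goes into the path unencoded, and `x-amz-security-token` is sent only when a session token is set (temporary AWS credentials have one, long-term access keys don't). The name `delete_aws_storage` is hypothetical.

```bash
# Hypothetical helper. Usage: delete_aws_storage <partition> <bucket_name>
delete_aws_storage() {
  local arn="arn:$1:s3:::$2"

  # Collect the curl options in the positional parameters.
  set -- -X DELETE \
    -H 'anthropic-version: 2026-10-21' \
    -H 'anthropic-beta: efs-2026-10-01' \
    --aws-sigv4 "aws:amz:$AWS_REGION:aws-external-anthropic" \
    --user "$AWS_ACCESS_KEY_ID:$AWS_SECRET_ACCESS_KEY" \
    -H "anthropic-workspace-id: $ANTHROPIC_AWS_WORKSPACE_ID"

  # Assumption: the token header is needed only for temporary credentials.
  if [ -n "${AWS_SESSION_TOKEN:-}" ]; then
    set -- "$@" -H "x-amz-security-token: $AWS_SESSION_TOKEN"
  fi

  # Assumption: the ARN is placed in the path without percent-encoding.
  curl "https://aws-external-anthropic.$AWS_REGION.api.aws/v1/organizations/external_storage/$arn" "$@"
}
```

For example, `delete_aws_storage aws example-bucket` targets `arn:aws:s3:::example-bucket`, where `example-bucket` is a placeholder name.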