---
title: Delete File
url: https://platform.claude.com/docs/en/api/beta/files/delete
---

# Delete File

**DELETE** `/v1/files/{file_id}`

Deletes the File identified by `file_id`.

## Path parameters

- `file_id: string`

  ID of the File to delete.

## Headers

- `"anthropic-version": optional string`

  The version of the Claude API you want to use.

  Read more about [versioning and our version history](https://platform.claude.com/docs/en/api/versioning?sdk=http).

- `"anthropic-beta": optional array of AnthropicBeta`

  Optional header to specify one or more beta versions to use.

  - `string`

  - `"computer-use-2024-10-22"`

  - `"computer-use-2025-01-24"`

  - `"output-128k-2025-02-19"`

  - `"mcp-client-2025-04-04"`

  - `"mcp-client-2025-11-20"`

  - `"dev-full-thinking-2025-05-14"`

  - `"interleaved-thinking-2025-05-14"`

  - `"code-execution-2025-05-22"`

  - `"context-1m-2025-08-07"`

  - `"context-management-2025-06-27"`

  - `"model-context-window-exceeded-2025-08-26"`

  - `"fast-mode-2026-02-01"`

  - `"output-300k-2026-03-24"`

  - `"user-profiles-2026-03-24"`

  - `"user-profiles-2026-08-18"`

  - `"user-profiles-2026-09-04"`

  - `"advisor-tool-2026-03-01"`

  - `"managed-agents-2026-04-01"`

  - `"dreaming-2026-04-21"`

  - `"thinking-token-count-2026-05-13"`

  - `"server-side-fallback-2026-06-01"`

  - `"server-side-fallback-2026-07-01"`

  - `"fallback-credit-2026-06-01"`

  - `"fallback-credit-2026-07-01"`

  - `"agent-memory-2026-07-22"`

  - `"mid-conversation-tool-changes-2026-07-01"`

  - `"compact-2026-01-12"`

  - `"computer-use-2025-11-24"`

  - `"mcp-tunnels-2026-06-22"`

  - `"structured-outputs-2025-11-13"`

  - `"task-budgets-2026-03-13"`

  - `"thinking-display-updates-2026-08-18"`

  - `"mid-conversation-output-config-2026-07-01"`

  - `"thinking-binding-controls-2026-08-01"`

  - `"mid-conversation-system-clear-at-2026-08-21"`

  - `"compact-2026-09-04"`

  - `"inline-tools-2026-09-15"`

  - `"mcp-client-2026-09-15"`

  - `"ce-plugins-2026-09-01"`

  - `"spend-limit-reads-2026-09-26"`

  - `"telemetry-destinations-2026-08-11"`

  - `"webhooks-2026-10-07"`

  - `"admin-user-sign-out-2026-10-08"`

  - `"message-threads-2026-08-12"`

  - `"analytics-usage-cost-2026-08-24"`

  - `"experimental-claude-tag-2026-10-21"`

  - `"admin-ip-allowlist-2026-10-22"`

  - `"ce-claude-code-managed-settings-2026-10-06"`

  - `"ce-connectors-2026-09-16"`

  - `"ce-project-tags-2026-10-09"`

  - `"efs-2026-10-01"`

  - `"google-managed-data-controls-2026-09-01"`

  - `"mcp-client-2026-11-21"`

  - `"platform-efs-attestation-2026-11-05"`

  - `"resumption-2026-10-08"`

  - `"thinking-display-titles-2026-12-01"`

  - `"user-profiles-billing-2026-10-01"`

- `"anthropic-workspace-id": optional string`

  Optional header to select the Workspace for this request. The value is a Workspace ID (for example, `wrkspc_011CZkZaBF1tNoB5wlCeusgy`).

  This header is needed only for credentials that can act on more than one Workspace. A credential that belongs to a specific Workspace may omit it; if sent, it must match that Workspace.
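
The headers above can be assembled conditionally, so the beta and Workspace headers are sent only when needed. This is a minimal sketch: the `request_headers` function and the `WORKSPACE_ID` variable are hypothetical, and several betas are joined with commas in one header. The two beta names come from the list above only to show the format; this endpoint is not stated to need them.

```bash
# Hypothetical helper: print one request header per line.
# Usage: request_headers [BETA...]
request_headers() {
  echo 'anthropic-version: 2026-10-21'

  # Multiple betas are comma-separated in a single header.
  # The subshell keeps the IFS change from leaking to the caller.
  if [ "$#" -gt 0 ]; then
    (IFS=,; echo "anthropic-beta: $*")
  fi

  # WORKSPACE_ID is a hypothetical variable; skip the header when it is empty.
  if [ -n "${WORKSPACE_ID:-}" ]; then
    echo "anthropic-workspace-id: $WORKSPACE_ID"
  fi
}

WORKSPACE_ID=wrkspc_011CZkZaBF1tNoB5wlCeusgy
request_headers compact-2026-09-04 mcp-client-2025-11-20
# anthropic-version: 2026-10-21
# anthropic-beta: compact-2026-09-04,mcp-client-2025-11-20
# anthropic-workspace-id: wrkspc_011CZkZaBF1tNoB5wlCeusgy
```

With curl 7.55.0 or later, the output can be piped into a request with `-H @-`, which reads headers from standard input.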

## Returns

- `BetaDeletedFile object`

  - `type: optional "file_deleted"`

    Deleted object type.

    For file deletion, this is always `"file_deleted"`.

    default: `"file_deleted"`

  - `id: string`

    ID of the deleted file.
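
One way to confirm a deletion is to check both fields of the returned object: `type` (falling back to its default when absent) and `id`. In this sketch, `is_deleted` is a hypothetical helper, and it assumes a flat JSON body with no escaped quotes, so `sed` stands in for a real JSON parser.

```bash
# Hypothetical helper: succeed if BODY confirms that FILE_ID was deleted.
# Usage: is_deleted FILE_ID BODY
is_deleted() {
  local body obj_type obj_id
  # Assumption: flat JSON with no escaped quotes, so whitespace can be stripped.
  body=$(printf '%s' "$2" | tr -d ' \t\r\n')
  obj_type=$(printf '%s\n' "$body" | sed -n 's/.*"type":"\([^"]*\)".*/\1/p')
  obj_id=$(printf '%s\n' "$body" | sed -n 's/.*"id":"\([^"]*\)".*/\1/p')

  # `type` is optional and defaults to "file_deleted"; `id` must match.
  [ "${obj_type:-file_deleted}" = file_deleted ] &&
    [ -n "$obj_id" ] && [ "$obj_id" = "$1" ]
}

response='{"id": "file_011CNha8iCJcU1wXNR6q4V8w", "type": "file_deleted"}'
if is_deleted file_011CNha8iCJcU1wXNR6q4V8w "$response"; then
  echo deleted  # prints "deleted"
fi
```

For anything beyond a quick script, a JSON tool such as `jq` is a safer way to read these fields.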

## Errors

Each code below is the value of `error.details.error_code` in the response body.

Like any method, this one can also return the general [HTTP errors](https://platform.claude.com/docs/en/api/errors?sdk=http).

- `claude_code_key_creator_not_member` (HTTP status 400)

  The API key belongs to the Claude Code workspace, and the user who created it is no longer a member of the organization or of that workspace.

- `cmek_key_disabled` (HTTP status 400)

  The workspace's customer-managed encryption key is disabled or revoked. Re-enable the key, then retry.

- `cmek_key_network_blocked` (HTTP status 400)

  The key management service's network access controls blocked the request to the workspace's customer-managed encryption key. The key itself may be healthy.

- `organization_on_hold` (HTTP status 400)

  Anthropic has disabled the organization for trust and safety reasons. An organization disabled for any other reason, such as billing, does not get this code. `appeal_url`, when present, is where the organization can appeal.
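
All four codes share HTTP status 400, so a client has to branch on `error_code` rather than on the status. The sketch below maps each code to a next step. The `next_step` function is hypothetical, and its messages are based on the descriptions above, not API output.

```bash
# Hypothetical helper: suggest a next step for an error_code value.
next_step() {
  case $1 in
    claude_code_key_creator_not_member)
      # The key's creator is no longer a member of the organization or workspace.
      echo 'check the membership of the user who created the key' ;;
    cmek_key_disabled)
      echo 're-enable the encryption key, then retry' ;;
    cmek_key_network_blocked)
      # Network access controls blocked the request; the key itself may be healthy.
      echo 'review the key management network access controls' ;;
    organization_on_hold)
      echo 'appeal at appeal_url, if present' ;;
    *)
      # Any other value, or none: fall back to the general HTTP errors.
      echo 'see the general HTTP errors' ;;
  esac
}

next_step cmek_key_disabled  # prints "re-enable the encryption key, then retry"
```

If `jq` is installed, `jq -r '.error.details.error_code // empty'` reads the code from a response body and prints nothing when the field is absent.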

## Example

```bash
# Requires FILE_ID and ANTHROPIC_API_KEY to be set.
curl "https://api.anthropic.com/v1/files/$FILE_ID" \
    -X DELETE \
    -H 'anthropic-version: 2026-10-21' \
    -H "Authorization: Bearer $ANTHROPIC_API_KEY"
```

### Response (200)

```json
{
  "id": "file_011CNha8iCJcU1wXNR6q4V8w",
  "type": "file_deleted"
}
```
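
By default, `curl` exits with status 0 even when the server returns an HTTP error, so a script may want to check the status code itself. This is a minimal sketch that wraps the same request; the `delete_file` function is hypothetical, and it treats any status other than 200 as a failure.

```bash
# Hypothetical wrapper: delete a File and fail on an HTTP error.
# Usage: delete_file FILE_ID
delete_file() {
  local response http_code body
  # -w appends the HTTP status code as the last line of the output.
  response=$(curl -sS -w '\n%{http_code}' \
    "https://api.anthropic.com/v1/files/$1" \
    -X DELETE \
    -H 'anthropic-version: 2026-10-21' \
    -H "Authorization: Bearer $ANTHROPIC_API_KEY") || return 1

  http_code=$(printf '%s\n' "$response" | tail -n 1)
  body=$(printf '%s\n' "$response" | sed '$d')

  # 200 is the status of the response shown above.
  if [ "$http_code" = 200 ]; then
    printf '%s\n' "$body"
  else
    printf 'HTTP %s: %s\n' "$http_code" "$body" >&2
    return 1
  fi
}
```

Calling `delete_file "$FILE_ID"` prints the response body on success and writes the status and error body to standard error otherwise.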

## Example (Claude Platform on AWS)

```bash
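# --aws-sigv4 requires curl 7.75.0 or later.
# The x-amz-security-token header applies to temporary AWS credentials.
curl "https://aws-external-anthropic.$AWS_REGION.api.aws/v1/files/$FILE_ID" \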
    -X DELETE \
    -H 'anthropic-version: 2026-10-21' \
    --aws-sigv4 "aws:amz:$AWS_REGION:aws-external-anthropic" \
    --user "$AWS_ACCESS_KEY_ID:$AWS_SECRET_ACCESS_KEY" \
    -H "x-amz-security-token: $AWS_SESSION_TOKEN" \
    -H "anthropic-workspace-id: $ANTHROPIC_AWS_WORKSPACE_ID"
```

## Example (Google Cloud, Anthropic managed)

```bash
# Authenticates with an access token from Application Default Credentials.
curl "https://claude.googleapis.com/v1/projects/$ANTHROPIC_GOOGLE_CLOUD_PROJECT/locations/global/workspaces/$ANTHROPIC_GOOGLE_CLOUD_WORKSPACE_ID/invoke/v1/files/$FILE_ID" \
    -X DELETE \
    -H 'anthropic-version: 2026-10-21' \
    -H "Authorization: Bearer $(gcloud auth application-default print-access-token)"
```

## Example (Microsoft Foundry)

```bash
# Authenticates with the api-key header instead of a bearer token.
curl "https://$ANTHROPIC_FOUNDRY_RESOURCE.services.ai.azure.com/anthropic/v1/files/$FILE_ID" \
    -X DELETE \
    -H 'anthropic-version: 2026-10-21' \
    -H "api-key: $ANTHROPIC_FOUNDRY_API_KEY"
```
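
All four examples end in the same `/v1/files/{file_id}` path and differ in base URL and authentication. A script that targets several platforms might select the base URL in one place, as sketched below. The `file_url` function and its platform labels are hypothetical; the URLs and environment variables are the ones used in the examples above, and authentication is left to the caller.

```bash
# Hypothetical helper: print the File URL for a platform.
# Usage: file_url PLATFORM FILE_ID (platform labels are made up for this sketch)
file_url() {
  local base
  case $1 in
    anthropic) base='https://api.anthropic.com' ;;
    aws) base="https://aws-external-anthropic.$AWS_REGION.api.aws" ;;
    google) base="https://claude.googleapis.com/v1/projects/$ANTHROPIC_GOOGLE_CLOUD_PROJECT/locations/global/workspaces/$ANTHROPIC_GOOGLE_CLOUD_WORKSPACE_ID/invoke" ;;
    foundry) base="https://$ANTHROPIC_FOUNDRY_RESOURCE.services.ai.azure.com/anthropic" ;;
    *) echo "unknown platform: $1" >&2; return 1 ;;
  esac
  # The endpoint path is the same on every platform.
  echo "$base/v1/files/$2"
}

file_url anthropic file_011CNha8iCJcU1wXNR6q4V8w
# https://api.anthropic.com/v1/files/file_011CNha8iCJcU1wXNR6q4V8w
```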