---
title: Delete Invite
url: https://platform.claude.com/docs/en/api/beta/organization/invites/delete
---

# Delete Invite

**DELETE** `/v1/organizations/invites/{invite_id}`

Delete a pending invite.

## Path parameters

- `invite_id: string`

  ID of the Invite to delete.

## Headers

- `"anthropic-version": optional string`

  The version of the Claude API you want to use.

  For details and the version history, see [versioning](https://platform.claude.com/docs/en/api/versioning?sdk=http).

## Returns

- `type: "invite_deleted"`

  Deleted object type.

  For Invites, this is always `"invite_deleted"`.

  default: invite_deleted

- `invite_id: string`

  ID of the deleted Invite.

- `id: string`

  **Deprecated**: Use `invite_id` instead; `id` always has the same value.

  ID of the Invite.
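
A minimal sketch of reading these fields: it confirms that `type` is `"invite_deleted"`, then reads `invite_id` rather than the deprecated `id`. The helpers `json_string_field` and `deleted_invite_id` are hypothetical, and the `sed` extraction assumes each key sits on the same line as an unescaped string value. A real JSON parser is the safer choice for anything more complex.

```bash
# Hypothetical helper: print the string value of key $1 from JSON text $2.
# Assumption: key and value share a line and the value has no escaped quotes.
json_string_field() {
  printf '%s\n' "$2" | sed -n "s/.*\"$1\"[[:space:]]*:[[:space:]]*\"\([^\"]*\)\".*/\1/p"
}

# Hypothetical helper: print invite_id, or fail if the body is not a deletion result.
deleted_invite_id() {
  [ "$(json_string_field type "$1")" = "invite_deleted" ] || return 1
  json_string_field invite_id "$1"
}

# Sample success body containing the three documented fields.
body='{
  "id": "invite_015gWxCN9Hfg2QhZwTK7Mdeu",
  "invite_id": "invite_015gWxCN9Hfg2QhZwTK7Mdeu",
  "type": "invite_deleted"
}'

deleted_invite_id "$body"  # prints invite_015gWxCN9Hfg2QhZwTK7Mdeu
```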

## Errors

In addition to the codes below, any method can return the general [HTTP errors](https://platform.claude.com/docs/en/api/errors?sdk=http).

Each code below is the value of `error.details.error_code` in the response body.

- `sandbox_egress_restricted` (HTTP status 403)

  The request came from a Claude sandbox with restricted network access, and such sandboxes are not allowed to make this request. Send it from outside the sandbox or from a sandbox with unrestricted network access.
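
A minimal sketch of branching on the HTTP status together with `error.details.error_code`. The function `explain_error` and its messages are hypothetical, and the sample body is trimmed to the documented path only; real error bodies may contain other fields.

```bash
# Hypothetical helper: $1 is the HTTP status, $2 is the response body.
explain_error() {
  # Assumption: error_code appears once, on the same line as its string value.
  error_code=$(printf '%s\n' "$2" |
    sed -n 's/.*"error_code"[[:space:]]*:[[:space:]]*"\([^"]*\)".*/\1/p')

  case "$1:$error_code" in
    403:sandbox_egress_restricted)
      echo "Resend from outside the sandbox or from an unrestricted sandbox." ;;
    *)
      # Anything else is treated as one of the general HTTP errors.
      echo "Unhandled error: HTTP $1" ;;
  esac
}

# Assumption: illustrative body reduced to error.details.error_code.
error_body='{"error": {"details": {"error_code": "sandbox_egress_restricted"}}}'

explain_error 403 "$error_body"
```

Matching on both values keeps this case separate from any other 403 response.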

## Example

```bash
# Requires INVITE_ID and ANTHROPIC_API_KEY to be set in the environment.
curl "https://api.anthropic.com/v1/organizations/invites/$INVITE_ID" \
    -X DELETE \
    -H 'anthropic-version: 2026-10-21' \
    -H "Authorization: Bearer $ANTHROPIC_API_KEY"
```

### Response (200)

```json
{
  "id": "invite_015gWxCN9Hfg2QhZwTK7Mdeu",
  "invite_id": "invite_015gWxCN9Hfg2QhZwTK7Mdeu",
  "type": "invite_deleted"
}
```
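
By default, `curl` exits with status 0 even when the server returns an HTTP error, so a script has to check the status code itself. The following is a minimal sketch that wraps the same request in a hypothetical `delete_invite` function, assuming that 200 is the only success status.

```bash
# Hypothetical wrapper: delete the Invite whose ID is $1.
# Requires ANTHROPIC_API_KEY to be set in the environment.
delete_invite() {
  # -w appends the HTTP status code on its own line after the body.
  response=$(curl -sS "https://api.anthropic.com/v1/organizations/invites/$1" \
    -X DELETE \
    -H 'anthropic-version: 2026-10-21' \
    -H "Authorization: Bearer $ANTHROPIC_API_KEY" \
    -w '\n%{http_code}') || return 1

  http_status=$(printf '%s\n' "$response" | tail -n 1)  # last line: status
  http_body=$(printf '%s\n' "$response" | sed '$d')     # everything else: body

  # Assumption: any status other than 200 is a failure.
  if [ "$http_status" = "200" ]; then
    printf '%s\n' "$http_body"
  else
    printf 'Delete failed (HTTP %s): %s\n' "$http_status" "$http_body" >&2
    return 1
  fi
}
```

Call it as `delete_invite "$INVITE_ID"`. It prints the response body on success; on an HTTP error it writes the status and body to stderr and returns a nonzero exit status.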