---
title: Delete Organization Webhook Endpoint
url: https://platform.claude.com/docs/en/api/beta/organization/webhooks/delete
---

# Delete Organization Webhook Endpoint

**DELETE** `/v1/organizations/webhooks/{webhook_endpoint_id}`

Delete an organization webhook endpoint.

Every request must include the beta header `anthropic-beta: webhooks-2026-10-07`. A request without it returns `404`, exactly as if this API did not exist.

Anthropic enables organization webhook endpoints separately for each organization; until they are enabled for yours, requests also return `404`. Organization webhook endpoints are in beta and are not available to organizations with HIPAA readiness enabled.
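
Because a `404` has more than one possible cause, a script probably should not treat it as "already deleted". The minimal sketch below sends the request and branches on the status code. The function name `delete_webhook_endpoint` and its messages are hypothetical.

```bash
# Hypothetical helper: delete one endpoint and report the outcome.
# Assumes ANTHROPIC_API_KEY is set in the environment.
delete_webhook_endpoint() {
  local status
  # Discard the body and capture only the HTTP status code.
  status=$(curl -sS -o /dev/null -w '%{http_code}' \
    "https://api.anthropic.com/v1/organizations/webhooks/$1" \
    -X DELETE \
    -H 'anthropic-version: 2026-10-21' \
    -H 'anthropic-beta: webhooks-2026-10-07' \
    -H "Authorization: Bearer $ANTHROPIC_API_KEY") || return 1

  case "$status" in
    200)
      echo "deleted $1"
      ;;
    404)
      # The beta header is always sent above, so check enablement.
      echo "404: check that the feature is enabled"
      return 1
      ;;
    *)
      echo "unexpected status $status"
      return 1
      ;;
  esac
}
```

Returning a nonzero exit status on `404` keeps a cleanup job from reporting success when nothing was deleted.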

## Path parameters

- `webhook_endpoint_id: string`

  ID of the webhook endpoint.

  maxLength: 2048
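
The length limit can be checked locally before a request is sent. This sketch uses a hypothetical helper, `webhook_url`, and assumes the ID contains only URL-safe characters, so it does no percent-encoding.

```bash
# Hypothetical helper: print the request URL for a webhook endpoint ID.
# Assumes the ID needs no percent-encoding.
webhook_url() {
  local id="$1"
  # Reject an empty ID or one longer than the documented maxLength of 2048.
  if [ -z "$id" ] || [ "${#id}" -gt 2048 ]; then
    echo "webhook_endpoint_id must be 1 to 2048 characters" >&2
    return 1
  fi
  printf 'https://api.anthropic.com/v1/organizations/webhooks/%s\n' "$id"
}
```

The empty check guards against an unset variable producing a URL with no ID in it.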

## Headers

- `"anthropic-version": optional string`

  The version of the Claude API you want to use.

  Read more about [versioning and our version history](https://platform.claude.com/docs/en/api/versioning?sdk=http).

- `"anthropic-beta": array of AnthropicBeta`

  This endpoint is in beta: requests must send `webhooks-2026-10-07` in this header.

  - `string`

  - `"computer-use-2024-10-22"`

  - `"computer-use-2025-01-24"`

  - `"output-128k-2025-02-19"`

  - `"mcp-client-2025-04-04"`

  - `"mcp-client-2025-11-20"`

  - `"dev-full-thinking-2025-05-14"`

  - `"interleaved-thinking-2025-05-14"`

  - `"code-execution-2025-05-22"`

  - `"context-1m-2025-08-07"`

  - `"context-management-2025-06-27"`

  - `"model-context-window-exceeded-2025-08-26"`

  - `"fast-mode-2026-02-01"`

  - `"output-300k-2026-03-24"`

  - `"user-profiles-2026-03-24"`

  - `"user-profiles-2026-08-18"`

  - `"user-profiles-2026-09-04"`

  - `"advisor-tool-2026-03-01"`

  - `"managed-agents-2026-04-01"`

  - `"dreaming-2026-04-21"`

  - `"thinking-token-count-2026-05-13"`

  - `"server-side-fallback-2026-06-01"`

  - `"server-side-fallback-2026-07-01"`

  - `"fallback-credit-2026-06-01"`

  - `"fallback-credit-2026-07-01"`

  - `"agent-memory-2026-07-22"`

  - `"mid-conversation-tool-changes-2026-07-01"`

  - `"compact-2026-01-12"`

  - `"computer-use-2025-11-24"`

  - `"mcp-tunnels-2026-06-22"`

  - `"structured-outputs-2025-11-13"`

  - `"task-budgets-2026-03-13"`

  - `"thinking-display-updates-2026-08-18"`

  - `"mid-conversation-output-config-2026-07-01"`

  - `"thinking-binding-controls-2026-08-01"`

  - `"mid-conversation-system-clear-at-2026-08-21"`

  - `"compact-2026-09-04"`

  - `"inline-tools-2026-09-15"`

  - `"mcp-client-2026-09-15"`

  - `"ce-plugins-2026-09-01"`

  - `"spend-limit-reads-2026-09-26"`

  - `"telemetry-destinations-2026-08-11"`

  - `"webhooks-2026-10-07"`

  - `"admin-user-sign-out-2026-10-08"`

  - `"message-threads-2026-08-12"`

  - `"analytics-usage-cost-2026-08-24"`

  - `"experimental-claude-tag-2026-10-21"`

  - `"admin-ip-allowlist-2026-10-22"`

  - `"ce-claude-code-managed-settings-2026-10-06"`

  - `"ce-connectors-2026-09-16"`

  - `"ce-project-tags-2026-10-09"`

  - `"efs-2026-10-01"`

  - `"google-managed-data-controls-2026-09-01"`

  - `"mcp-client-2026-11-21"`

  - `"platform-efs-attestation-2026-11-05"`

  - `"resumption-2026-10-08"`

  - `"thinking-display-titles-2026-12-01"`

  - `"user-profiles-billing-2026-10-01"`
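
Since `anthropic-beta` is an array, a request may carry several values, but `webhooks-2026-10-07` must always be one of them. The sketch below builds the header with that value included exactly once. It assumes array values are sent comma-separated in a single header, and the helper name `beta_header` is hypothetical.

```bash
# Hypothetical helper: print an anthropic-beta header line.
# Assumes multiple values are joined with commas in one header.
beta_header() {
  # Start with the value this endpoint requires.
  local value="webhooks-2026-10-07"
  local name
  for name in "$@"; do
    case ",$value," in
      *",$name,"*) ;;                # Already present: skip the duplicate.
      *) value="$value,$name" ;;     # New value: append it.
    esac
  done
  printf 'anthropic-beta: %s\n' "$value"
}
```

The output can be passed to curl as `-H "$(beta_header)"`, with any extra beta names as arguments.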

## Returns

- `BetaDeletedOrganizationWebhookEndpoint object`

  A deleted organization webhook endpoint.

  - `type: "webhook_endpoint_deleted"`

    Always `webhook_endpoint_deleted`.

    default: webhook_endpoint_deleted

  - `webhook_endpoint_id: string`

    ID of the deleted webhook endpoint.

  - `id: string`

    **Deprecated**: Use `webhook_endpoint_id` instead; `id` always has the same value.

    ID of the deleted webhook endpoint.
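
One way to consume this object is to confirm `type` and then read `webhook_endpoint_id` rather than the deprecated `id`. In this sketch, `string_field` and `deleted_endpoint_id` are hypothetical helpers. They match text with `sed` instead of parsing JSON, which assumes a flat object whose string values contain no escaped quotes.

```bash
# Hypothetical helper: print the string value of key $1 in JSON text $2.
# Assumes a flat object, no escaped quotes, and each key on the same line as its value.
string_field() {
  printf '%s\n' "$2" |
    sed -n 's/.*"'"$1"'"[[:space:]]*:[[:space:]]*"\([^"]*\)".*/\1/p'
}

# Hypothetical helper: print the deleted ID, or fail on any other object type.
deleted_endpoint_id() {
  [ "$(string_field type "$1")" = "webhook_endpoint_deleted" ] || return 1
  # Read the current field, not the deprecated "id".
  string_field webhook_endpoint_id "$1"
}
```

A real JSON parser such as `jq` is a sturdier choice where one is available.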

## Errors

In addition to the codes listed below, any method can return the general [HTTP errors](https://platform.claude.com/docs/en/api/errors?sdk=http).

Each code below is the value of `error.details.error_code` in the response body.

- `sandbox_egress_restricted` (HTTP status 403)

  The request came from a Claude sandbox with restricted network access, and such sandboxes are not allowed to call this endpoint. Send the request from outside the sandbox, or from a sandbox with unrestricted network access.
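
To tell this error apart from other `403` responses, a client can check the error code as well as the status. The sketch below uses a hypothetical `explain_error` helper. It matches text with `sed`, assuming the key `error_code` appears only at `error.details.error_code`, and the sample body is trimmed to that one field for illustration.

```bash
# Hypothetical helper: describe a failure given its status ($1) and body ($2).
explain_error() {
  local code
  # Assumes "error_code" occurs once, at error.details.error_code.
  code=$(printf '%s\n' "$2" |
    sed -n 's/.*"error_code"[[:space:]]*:[[:space:]]*"\([^"]*\)".*/\1/p')

  if [ "$1" = "403" ] && [ "$code" = "sandbox_egress_restricted" ]; then
    echo "resend from outside the restricted sandbox"
  else
    # Anything else falls back to the general HTTP errors.
    echo "HTTP $1: see the general HTTP errors"
  fi
}

# Illustrative body, trimmed to the one field this helper reads.
explain_error 403 '{"error":{"details":{"error_code":"sandbox_egress_restricted"}}}'
```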

## Example

```bash
# Requires WEBHOOK_ENDPOINT_ID and ANTHROPIC_API_KEY to be set in the environment.
curl "https://api.anthropic.com/v1/organizations/webhooks/$WEBHOOK_ENDPOINT_ID" \
    -X DELETE \
    -H 'anthropic-version: 2026-10-21' \
    -H 'anthropic-beta: webhooks-2026-10-07' \
    -H "Authorization: Bearer $ANTHROPIC_API_KEY"
```

### Response (200)

```json
{
  "id": "id",
  "type": "webhook_endpoint_deleted",
  "webhook_endpoint_id": "webhook_endpoint_id"
}
```