---
title: Delete Plugin
url: https://platform.claude.com/docs/en/api/beta/organization/plugins/delete
---

# Delete Plugin

**DELETE** `/v1/organizations/plugins/{plugin_id}`

Permanently delete a Plugin and every version it holds, exactly as when an
administrator deletes it in claude.ai. The Plugin may belong to the organization or
to a member, including a member who has since left the organization. Do not delete a
Plugin only because your pipeline did not create it: a member or an administrator
might have added it in claude.ai.
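
One way to follow this advice is to delete only IDs that someone has reviewed. This is a minimal sketch, assuming a hypothetical `delete_if_approved` helper and a hypothetical approval file with one Plugin ID per line. The URL and headers come from the Example section of this page.

```bash
# Hypothetical helper: delete a Plugin only if its ID appears in a reviewed list.
# Usage: delete_if_approved PLUGIN_ID APPROVAL_FILE
delete_if_approved() {
  plugin_id="$1"
  approval_file="$2"  # Assumption: plain text, one Plugin ID per line.

  # -x matches whole lines and -F disables regular expressions,
  # so a partial ID never counts as approved.
  if ! grep -qxF -- "$plugin_id" "$approval_file"; then
    echo "Skipped $plugin_id: not in $approval_file" >&2
    return 1
  fi

  curl -sS "https://api.anthropic.com/v1/organizations/plugins/$plugin_id" \
      -X DELETE \
      -H 'anthropic-version: 2026-10-21' \
      -H "Authorization: Bearer $ANTHROPIC_API_KEY"
}
```

Because deletion is permanent, the sketch skips any ID that is not listed instead of deleting every ID it does not recognize.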

Deleting an organization-owned Plugin also deletes its installation settings.
Deleting a member-owned Plugin withdraws its shares and removes it from its owner.

To take an organization-owned Plugin out of use reversibly, set its
organization-wide installation setting to `not_available` instead. Group settings
override the organization-wide setting for their members, so remove or change those
as well.

Only a Plugin in a `manual` marketplace can be deleted with this endpoint. Deleting a
Plugin synchronized from a repository returns HTTP status 400; remove it from the
repository instead.

**Accepted credentials:** an Admin API key with the `write:plugins` scope.

**Rate limit:** 60 requests per minute per organization, shared by all Plugins API requests that create, change, or delete something.
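
A limit of 60 requests per minute averages one request per second, so a bulk cleanup needs pacing. This is a minimal sketch of fixed-interval pacing, assuming a hypothetical `delete_paced` helper and a hypothetical `DELETE_INTERVAL_SECONDS` variable. The two-second default is an illustrative choice, not a documented value.

```bash
# Hypothetical helper: read Plugin IDs from stdin (one per line), delete each one,
# and print "ID HTTP_STATUS" for every request.
delete_paced() {
  # Assumption: a 2-second pause caps this loop at 30 requests per minute.
  interval="${DELETE_INTERVAL_SECONDS:-2}"

  # The second test keeps a final line that has no trailing newline.
  while IFS= read -r plugin_id || [ -n "$plugin_id" ]; do
    [ -n "$plugin_id" ] || continue  # Skip blank lines.

    # Discard the body and keep only the HTTP status code.
    http_status=$(curl -sS -o /dev/null -w '%{http_code}' \
        "https://api.anthropic.com/v1/organizations/plugins/$plugin_id" \
        -X DELETE \
        -H 'anthropic-version: 2026-10-21' \
        -H "Authorization: Bearer $ANTHROPIC_API_KEY")

    printf '%s %s\n' "$plugin_id" "$http_status"
    sleep "$interval"
  done
}
```

Staying at about half the limit leaves room for other create, change, or delete requests from the same organization, which count against the same budget.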

The `anthropic-beta: ce-plugins-2026-09-01` header is accepted but not required. A request without it must send `anthropic-version`.

The Plugins API is available to Claude Enterprise organizations only. It is not available to Claude Platform (Claude Console) organizations, or to organizations with HIPAA readiness enabled.
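
The header rule allows two request shapes. This sketch shows both: one without the beta header and one with it. The function names are hypothetical.

```bash
# Hypothetical helper: no beta header, so anthropic-version is required.
delete_with_version() {
  curl -sS "https://api.anthropic.com/v1/organizations/plugins/$1" \
      -X DELETE \
      -H 'anthropic-version: 2026-10-21' \
      -H "Authorization: Bearer $ANTHROPIC_API_KEY"
}

# Hypothetical helper: also send the optional beta header.
delete_with_beta() {
  curl -sS "https://api.anthropic.com/v1/organizations/plugins/$1" \
      -X DELETE \
      -H 'anthropic-version: 2026-10-21' \
      -H 'anthropic-beta: ce-plugins-2026-09-01' \
      -H "Authorization: Bearer $ANTHROPIC_API_KEY"
}
```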

## Path parameters

- `plugin_id: string`

  ID of the Plugin (prefixed `plugin_`).
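
A script can check the prefix before it builds the URL, which catches an empty variable or an ID of another resource type. This is a minimal sketch with a hypothetical `is_plugin_id` helper. It assumes nothing about the ID beyond the `plugin_` prefix and a non-empty suffix.

```bash
# Hypothetical helper: succeed only for "plugin_" followed by at least one character.
is_plugin_id() {
  case "$1" in
    plugin_?*) return 0 ;;
    *) return 1 ;;
  esac
}
```

Passing this check does not mean the Plugin exists; only the API can confirm that.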

## Headers

- `"anthropic-version": optional string`

  The version of the Claude API you want to use. Required if the request does not send the `anthropic-beta: ce-plugins-2026-09-01` header.

  Read more about [versioning and our version history](https://platform.claude.com/docs/en/api/versioning?sdk=http).

- `"anthropic-beta": optional array of AnthropicBeta`

  Optional header to specify the beta version(s) you want to use.

  - `string`

  - `"computer-use-2024-10-22"`

  - `"computer-use-2025-01-24"`

  - `"output-128k-2025-02-19"`

  - `"mcp-client-2025-04-04"`

  - `"mcp-client-2025-11-20"`

  - `"dev-full-thinking-2025-05-14"`

  - `"interleaved-thinking-2025-05-14"`

  - `"code-execution-2025-05-22"`

  - `"context-1m-2025-08-07"`

  - `"context-management-2025-06-27"`

  - `"model-context-window-exceeded-2025-08-26"`

  - `"fast-mode-2026-02-01"`

  - `"output-300k-2026-03-24"`

  - `"user-profiles-2026-03-24"`

  - `"user-profiles-2026-08-18"`

  - `"user-profiles-2026-09-04"`

  - `"advisor-tool-2026-03-01"`

  - `"managed-agents-2026-04-01"`

  - `"dreaming-2026-04-21"`

  - `"thinking-token-count-2026-05-13"`

  - `"server-side-fallback-2026-06-01"`

  - `"server-side-fallback-2026-07-01"`

  - `"fallback-credit-2026-06-01"`

  - `"fallback-credit-2026-07-01"`

  - `"agent-memory-2026-07-22"`

  - `"mid-conversation-tool-changes-2026-07-01"`

  - `"compact-2026-01-12"`

  - `"computer-use-2025-11-24"`

  - `"mcp-tunnels-2026-06-22"`

  - `"structured-outputs-2025-11-13"`

  - `"task-budgets-2026-03-13"`

  - `"thinking-display-updates-2026-08-18"`

  - `"mid-conversation-output-config-2026-07-01"`

  - `"thinking-binding-controls-2026-08-01"`

  - `"mid-conversation-system-clear-at-2026-08-21"`

  - `"compact-2026-09-04"`

  - `"inline-tools-2026-09-15"`

  - `"mcp-client-2026-09-15"`

  - `"ce-plugins-2026-09-01"`

  - `"spend-limit-reads-2026-09-26"`

  - `"telemetry-destinations-2026-08-11"`

  - `"webhooks-2026-10-07"`

  - `"admin-user-sign-out-2026-10-08"`

  - `"message-threads-2026-08-12"`

  - `"analytics-usage-cost-2026-08-24"`

  - `"experimental-claude-tag-2026-10-21"`

  - `"admin-ip-allowlist-2026-10-22"`

  - `"ce-claude-code-managed-settings-2026-10-06"`

  - `"ce-connectors-2026-09-16"`

  - `"ce-project-tags-2026-10-09"`

  - `"efs-2026-10-01"`

  - `"google-managed-data-controls-2026-09-01"`

  - `"mcp-client-2026-11-21"`

  - `"platform-efs-attestation-2026-11-05"`

  - `"resumption-2026-10-08"`

  - `"thinking-display-titles-2026-12-01"`

  - `"user-profiles-billing-2026-10-01"`

## Returns

- `BetaDeletedPlugin object`

  - `type: "plugin_deleted"`

    Always `plugin_deleted`.

    default: plugin_deleted

  - `plugin_id: string`

    The deleted Plugin's ID.

  - `id: string`

    **Deprecated**: Use `plugin_id` instead; `id` always has the same value.

    The deleted Plugin's ID.
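
A caller can confirm the deletion by checking `type` and reading `plugin_id` rather than the deprecated `id`. This is a minimal sketch with a hypothetical `deleted_plugin_id` helper. It matches text instead of parsing JSON, assuming the flat response object described here.

```bash
# Hypothetical helper: read a response body from stdin and print its plugin_id.
# Returns 1 if the body is not a plugin_deleted object.
deleted_plugin_id() {
  body=$(cat)

  printf '%s\n' "$body" |
    grep -q '"type"[[:space:]]*:[[:space:]]*"plugin_deleted"' || return 1

  # Assumption: the object is flat, so the only "plugin_id" key is the one we want.
  printf '%s\n' "$body" |
    sed -n 's/.*"plugin_id"[[:space:]]*:[[:space:]]*"\([^"]*\)".*/\1/p'
}
```

Where `jq` is installed, `jq -r '.plugin_id'` is a sturdier way to read the same field.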

## Errors

Any method can also return the general [HTTP errors](https://platform.claude.com/docs/en/api/errors?sdk=http).

Each code below is the value of `error.details.error_code` in the response body.

- `cmek_key_disabled` (HTTP status 400)

  The workspace's customer-managed encryption key is disabled or revoked. Re-enable the key, then retry.

- `sandbox_egress_restricted` (HTTP status 403)

  The request came from a Claude sandbox with restricted network access, which is not allowed to make this request. Send it from outside the sandbox, or from a sandbox with unrestricted network access.
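
The codes above can be mapped to a next step. This is a minimal sketch with a hypothetical `explain_error` helper and illustrative messages. It matches text instead of parsing JSON, assuming `error_code` appears at most once in the response body.

```bash
# Hypothetical helper: read an error body from stdin and print a suggested action.
explain_error() {
  # Assumption: the only "error_code" key is error.details.error_code.
  code=$(sed -n 's/.*"error_code"[[:space:]]*:[[:space:]]*"\([^"]*\)".*/\1/p')

  case "$code" in
    cmek_key_disabled)
      echo "Re-enable the encryption key, then retry." ;;
    sandbox_egress_restricted)
      echo "Retry from outside the restricted sandbox." ;;
    *)
      # No code, or a code not listed for this endpoint.
      echo "Check the HTTP status and the general HTTP errors." ;;
  esac
}
```

Branching on `error_code` is safer than branching on the status alone: a 400 can mean a disabled key or an attempt to delete a Plugin synchronized from a repository.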

## Example

```bash
# ANTHROPIC_API_KEY must hold an Admin API key with the write:plugins scope.
curl "https://api.anthropic.com/v1/organizations/plugins/$PLUGIN_ID" \
    -X DELETE \
    -H 'anthropic-version: 2026-10-21' \
    -H "Authorization: Bearer $ANTHROPIC_API_KEY"
```

### Response (200)

```json
{
  "id": "plugin_01JyHfbRkZvD1gW7oTqXc3Ne",
  "plugin_id": "plugin_01JyHfbRkZvD1gW7oTqXc3Ne",
  "type": "plugin_deleted"
}
```