---
title: Delete RBAC Group
url: https://platform.claude.com/docs/en/api/beta/organization/rbac_groups/delete
---

# Delete RBAC Group

**DELETE** `/v1/organizations/rbac_groups/{rbac_group_id}`

Delete an RBAC Group. While a directory is connected, groups provisioned by an identity provider (source type `"scim"`) cannot be deleted through the API.

The RBAC Groups API is available to Claude Enterprise organizations only.

## Path parameters

- `rbac_group_id: string`

  ID of the RBAC Group.

## Headers

- `"anthropic-version": optional string`

  The version of the Claude API you want to use.

  Read more about [versioning and our version history](https://platform.claude.com/docs/en/api/versioning?sdk=http).

## Returns

- `BetaDeletedRBACGroup object`

  - `type: "rbac_group_deleted"`

    Deleted object type.

    For RBAC Groups, this is always `"rbac_group_deleted"`.

    Default: `"rbac_group_deleted"`

  - `rbac_group_id: string`

    ID of the RBAC Group.

  - `id: string`

    **Deprecated**: Use `rbac_group_id` instead; `id` always has the same value.

    ID of the RBAC Group.
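
Because `id` is deprecated, a client would typically check `type` and then read `rbac_group_id`. A minimal sketch of that check follows. The function name `deleted_group_id` and the ID `rbac_group_example` are hypothetical, and the pattern matching assumes a flat response object whose values contain no escaped quotes.

```bash
# Hypothetical helper: print the deleted group's ID from a response body.
# Assumption: the body is a flat JSON object with no escaped quotes in values.
deleted_group_id() {
  # Join the body onto one line so pretty-printed JSON also matches.
  flat=$(printf '%s' "$1" | tr '\n' ' ')

  # Fail unless the object type confirms a deletion.
  printf '%s\n' "$flat" |
    grep -q '"type"[[:space:]]*:[[:space:]]*"rbac_group_deleted"' || return 1

  # Read rbac_group_id rather than the deprecated id field.
  printf '%s\n' "$flat" |
    sed -n 's/.*"rbac_group_id"[[:space:]]*:[[:space:]]*"\([^"]*\)".*/\1/p'
}

# rbac_group_example is a placeholder ID, not a real group.
deleted_group_id '{"rbac_group_id": "rbac_group_example", "type": "rbac_group_deleted"}'
# prints: rbac_group_example
```

Pattern matching keeps the sketch free of dependencies; a dedicated JSON parser is likely the safer choice in production code.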

## Errors

Each code below is the value of `error.details.error_code` in the response body.

In addition to these codes, any method can return the general [HTTP errors](https://platform.claude.com/docs/en/api/errors?sdk=http).

- `rbac_group_grants_owner_access` (HTTP status 400)

  A role attached to an RBAC Group in the request grants owner access, so this API does not add members to that group (directly or through an invite), remove its members, or delete it. Make the change in the organization's admin settings in Claude.

- `rbac_group_owner_access_unconfirmed` (HTTP status 400)

  The API could not finish checking whether an RBAC Group in the request grants owner access, so it made no change. Retrying the same request will not help. Make the change in the organization's admin settings in Claude.

- `sandbox_egress_restricted` (HTTP status 403)

  The request came from a Claude sandbox with restricted network access, and such sandboxes are not allowed to make this request. Send it from outside the sandbox, or from a sandbox with unrestricted network access.
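
Two of these codes share HTTP status 400, so a client may want to branch on `error.details.error_code` rather than on the status alone. The following is a minimal sketch that maps each code above to a next step. The function name `next_step` and the labels it prints are hypothetical, and it assumes `error_code` appears at most once in the response body.

```bash
# Hypothetical helper: map an error response body to a suggested next step.
# Assumption: "error_code" appears at most once in the body.
next_step() {
  code=$(printf '%s' "$1" | tr '\n' ' ' |
    sed -n 's/.*"error_code"[[:space:]]*:[[:space:]]*"\([^"]*\)".*/\1/p')

  # The printed labels are illustrative and are not part of the API.
  case "$code" in
    rbac_group_grants_owner_access|rbac_group_owner_access_unconfirmed)
      # Make the change in the organization's admin settings in Claude.
      echo "use_admin_settings" ;;
    sandbox_egress_restricted)
      # Resend from outside the sandbox or from an unrestricted sandbox.
      echo "send_from_unrestricted_network" ;;
    *)
      # No endpoint-specific code: fall back to the general HTTP errors.
      echo "see_general_http_errors" ;;
  esac
}

# Trimmed, illustrative body containing only the field this helper reads.
next_step '{"error": {"details": {"error_code": "sandbox_egress_restricted"}}}'
# prints: send_from_unrestricted_network
```

None of the three specific branches resends the request unchanged, since each code calls for making the change somewhere else or sending the request from a different environment.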

## Example

```bash
# Requires RBAC_GROUP_ID and ANTHROPIC_API_KEY to be set in the environment.
curl "https://api.anthropic.com/v1/organizations/rbac_groups/$RBAC_GROUP_ID" \
    -X DELETE \
    -H 'anthropic-version: 2026-10-21' \
    -H "Authorization: Bearer $ANTHROPIC_API_KEY"
```

### Response (200)

```json
{
  "id": "rbac_group_012rppKaSVsmTo6NqRDXQXNF",
  "rbac_group_id": "rbac_group_012rppKaSVsmTo6NqRDXQXNF",
  "type": "rbac_group_deleted"
}
```
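
By default, `curl` exits with status 0 even when the server responds with 400 or 403, so a script may need to check the HTTP status itself. A minimal sketch that wraps the same request follows. The function name `delete_rbac_group` is hypothetical, and the sketch assumes that 200 is the only success status and that `ANTHROPIC_API_KEY` is set.

```bash
# Hypothetical wrapper: delete one group and fail on any non-200 status.
# Assumptions: 200 is the only success status; ANTHROPIC_API_KEY is set.
delete_rbac_group() {
  # -w appends the HTTP status code on its own line after the body.
  response=$(curl -sS -X DELETE -w '\n%{http_code}' \
    "https://api.anthropic.com/v1/organizations/rbac_groups/$1" \
    -H 'anthropic-version: 2026-10-21' \
    -H "Authorization: Bearer $ANTHROPIC_API_KEY") || return 1

  # Split the captured output: last line is the status, the rest is the body.
  http_status=$(printf '%s\n' "$response" | tail -n 1)
  body=$(printf '%s\n' "$response" | sed '$d')

  if [ "$http_status" = "200" ]; then
    printf '%s\n' "$body"
  else
    # Send the error body to stderr so its error code can be inspected.
    printf 'HTTP %s: %s\n' "$http_status" "$body" >&2
    return 1
  fi
}
```

Calling `delete_rbac_group "$RBAC_GROUP_ID"` prints the response body on success and returns a nonzero status otherwise, so it can be used directly in an `if` statement.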