---
title: Delete RBAC Group Claude Code Managed Settings
url: https://platform.claude.com/docs/en/api/beta/organization/claude_code/managed_settings/rbac_groups/delete
---

# Delete RBAC Group Claude Code Managed Settings

**DELETE** `/v1/organizations/claude_code/managed_settings/rbac_groups/{rbac_group_id}`

Delete an RBAC Group's Claude Code managed settings and remove the group from `rbac_group_order`.

A group with no settings returns `404` with the error code `rbac_group_managed_settings_not_found`. If a delete returns `503` and the retry returns this code, the settings have already been deleted.

**Accepted credentials:** an organization-level Admin API key with the `write:claude_code_managed_settings` scope.

Every request must include the beta header `anthropic-beta: ce-claude-code-managed-settings-2026-10-06`. A request without it, or from an organization not enabled for this beta, returns `404`. The Claude Code Managed Settings API is in beta and is available to Claude Enterprise organizations only.

A write that returns `503` may still have been applied. Retrying it is safe.
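
The `503` and `404` rules can be combined into a retry loop. This is a minimal sketch: the function name `delete_group_settings`, the default of three attempts, and the linear backoff are illustrative assumptions, not part of the API. It also matches the error code as a plain substring, which is a simplification of parsing `error.details.error_code`.

```bash
# Hypothetical helper: delete a group's settings, retrying on 503.
# Usage: delete_group_settings <rbac_group_id> [max_attempts]
delete_group_settings() {
  local group_id="$1"
  local max_attempts="${2:-3}"  # Assumption: three attempts by default.
  local url="https://api.anthropic.com/v1/organizations/claude_code/managed_settings/rbac_groups/$group_id"
  local saw_503=false attempt=1 response status body

  while [ "$attempt" -le "$max_attempts" ]; do
    # -w appends the HTTP status code on its own line after the body.
    response=$(curl -sS "$url" \
        -X DELETE \
        -H 'anthropic-version: 2026-10-21' \
        -H 'anthropic-beta: ce-claude-code-managed-settings-2026-10-06' \
        -H "Authorization: Bearer $ANTHROPIC_API_KEY" \
        -w '\n%{http_code}') || return 1
    status=$(printf '%s\n' "$response" | tail -n 1)
    body=$(printf '%s\n' "$response" | sed '$d')

    case "$status" in
      200)
        echo "deleted"
        return 0
        ;;
      503)
        # The delete may have been applied, so remember this and retry.
        saw_503=true
        ;;
      404)
        # After a 503, this error code means the settings are gone.
        if [ "$saw_503" = true ] &&
            printf '%s\n' "$body" | grep -q '"rbac_group_managed_settings_not_found"'; then
          echo "deleted"
          return 0
        fi
        printf '%s\n' "$body" >&2
        return 1
        ;;
      *)
        printf '%s\n' "$body" >&2
        return 1
        ;;
    esac

    # Assumption: wait one more second before each successive retry.
    if [ "$attempt" -lt "$max_attempts" ]; then
      sleep "$attempt"
    fi
    attempt=$((attempt + 1))
  done

  echo "still receiving 503 after $max_attempts attempts" >&2
  return 1
}
```

Calling `delete_group_settings "$RBAC_GROUP_ID"` treats a `404` as success only after an earlier `503` and only when the error code matches. Checking the code matters because a missing beta header also returns `404`.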

## Path parameters

- `rbac_group_id: string`

  The RBAC Group's ID, prefixed `rbac_group_`.

## Headers

- `"anthropic-version": optional string`

  The version of the Claude API you want to use.

  Read more about [versioning and our version history](https://platform.claude.com/docs/en/api/versioning?sdk=http).

- `"anthropic-beta": array of AnthropicBeta`

  This endpoint is in beta: requests must send `ce-claude-code-managed-settings-2026-10-06` in this header.

  - `string`

  - `"computer-use-2024-10-22"`

  - `"computer-use-2025-01-24"`

  - `"output-128k-2025-02-19"`

  - `"mcp-client-2025-04-04"`

  - `"mcp-client-2025-11-20"`

  - `"dev-full-thinking-2025-05-14"`

  - `"interleaved-thinking-2025-05-14"`

  - `"code-execution-2025-05-22"`

  - `"context-1m-2025-08-07"`

  - `"context-management-2025-06-27"`

  - `"model-context-window-exceeded-2025-08-26"`

  - `"fast-mode-2026-02-01"`

  - `"output-300k-2026-03-24"`

  - `"user-profiles-2026-03-24"`

  - `"user-profiles-2026-08-18"`

  - `"user-profiles-2026-09-04"`

  - `"advisor-tool-2026-03-01"`

  - `"managed-agents-2026-04-01"`

  - `"dreaming-2026-04-21"`

  - `"thinking-token-count-2026-05-13"`

  - `"server-side-fallback-2026-06-01"`

  - `"server-side-fallback-2026-07-01"`

  - `"fallback-credit-2026-06-01"`

  - `"fallback-credit-2026-07-01"`

  - `"agent-memory-2026-07-22"`

  - `"mid-conversation-tool-changes-2026-07-01"`

  - `"compact-2026-01-12"`

  - `"computer-use-2025-11-24"`

  - `"mcp-tunnels-2026-06-22"`

  - `"structured-outputs-2025-11-13"`

  - `"task-budgets-2026-03-13"`

  - `"thinking-display-updates-2026-08-18"`

  - `"mid-conversation-output-config-2026-07-01"`

  - `"thinking-binding-controls-2026-08-01"`

  - `"mid-conversation-system-clear-at-2026-08-21"`

  - `"compact-2026-09-04"`

  - `"inline-tools-2026-09-15"`

  - `"mcp-client-2026-09-15"`

  - `"ce-plugins-2026-09-01"`

  - `"spend-limit-reads-2026-09-26"`

  - `"telemetry-destinations-2026-08-11"`

  - `"webhooks-2026-10-07"`

  - `"admin-user-sign-out-2026-10-08"`

  - `"message-threads-2026-08-12"`

  - `"analytics-usage-cost-2026-08-24"`

  - `"experimental-claude-tag-2026-10-21"`

  - `"admin-ip-allowlist-2026-10-22"`

  - `"ce-claude-code-managed-settings-2026-10-06"`

  - `"ce-connectors-2026-09-16"`

  - `"ce-project-tags-2026-10-09"`

  - `"efs-2026-10-01"`

  - `"google-managed-data-controls-2026-09-01"`

  - `"mcp-client-2026-11-21"`

  - `"platform-efs-attestation-2026-11-05"`

  - `"resumption-2026-10-08"`

  - `"thinking-display-titles-2026-12-01"`

  - `"user-profiles-billing-2026-10-01"`

## Returns

- `BetaDeletedClaudeCodeRBACGroupManagedSettings object`

  - `type: "claude_code_rbac_group_managed_settings_deleted"`

    Always `claude_code_rbac_group_managed_settings_deleted`.

    default: `claude_code_rbac_group_managed_settings_deleted`

  - `rbac_group_id: string`

    The RBAC Group's ID, prefixed `rbac_group_`.

## Errors

In addition to the codes listed here, any method can return the general [HTTP errors](https://platform.claude.com/docs/en/api/errors?sdk=http).

Each code below is the value of `error.details.error_code` in the response body.

- `cmek_key_disabled` (HTTP status 400)

  The workspace's customer-managed encryption key is disabled or revoked. Re-enable the key, then retry.

- `settings_history_limit_exceeded` (HTTP status 400)

  The organization has reached its settings history limit, a cap on stored versions of its settings documents. Nothing in the API or claude.ai lowers the count, so contact support.

  At the limit, creating or deleting group settings, creating or clearing the default settings, and reordering are all refused. Changing the mode still works, unless the change would copy the organization settings into a new default.

- `sandbox_egress_restricted` (HTTP status 403)

  The request came from a Claude sandbox with restricted network access, and such sandboxes cannot make this request. Send it from outside the sandbox, or from a sandbox with unrestricted network access.

- `rbac_group_managed_settings_not_found` (HTTP status 404)

  This RBAC Group has no Claude Code managed settings.
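
A client can branch on these codes to suggest a next step. The sketch below is one possible approach: the function name `explain_delete_error`, the message wording, and the sample body (trimmed to the `error.details.error_code` path) are illustrative assumptions. It extracts the code with `sed` to avoid extra dependencies, assuming `error_code` appears only once in the body.

```bash
# Hypothetical helper: read an error body on stdin and print a next step.
explain_delete_error() {
  local code
  # Assumption: the first "error_code" key is error.details.error_code.
  code=$(sed -n 's/.*"error_code"[[:space:]]*:[[:space:]]*"\([^"]*\)".*/\1/p' | head -n 1)

  case "$code" in
    cmek_key_disabled)
      echo "Re-enable the customer-managed encryption key, then retry." ;;
    settings_history_limit_exceeded)
      echo "Settings history limit reached. Contact support." ;;
    sandbox_egress_restricted)
      echo "Send the request from outside the restricted sandbox." ;;
    rbac_group_managed_settings_not_found)
      echo "The group has no managed settings to delete." ;;
    *)
      # No code, or one not listed for this endpoint.
      echo "Check the general HTTP errors." ;;
  esac
}

# Illustrative body, trimmed to the field the helper reads.
echo '{"error": {"details": {"error_code": "cmek_key_disabled"}}}' | explain_delete_error
# prints: Re-enable the customer-managed encryption key, then retry.
```

Branching on the code rather than the status is useful here because two of the codes share HTTP status 400 but need different fixes. A JSON parser is likely the more robust choice in production scripts.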

## Example

```bash
curl "https://api.anthropic.com/v1/organizations/claude_code/managed_settings/rbac_groups/$RBAC_GROUP_ID" \
    -X DELETE \
    -H 'anthropic-version: 2026-10-21' \
    -H 'anthropic-beta: ce-claude-code-managed-settings-2026-10-06' \
    -H "Authorization: Bearer $ANTHROPIC_API_KEY"
```

### Response (200)

```json
{
  "rbac_group_id": "rbac_group_012rppKaSVsmTo6NqRDXQXNF",
  "type": "claude_code_rbac_group_managed_settings_deleted"
}
```