---
title: Delete Service Account Workspace Member
url: https://platform.claude.com/docs/en/api/beta/organization/workspaces/service_accounts/remove
---

# Delete Service Account Workspace Member

**DELETE** `/v1/organizations/workspaces/{workspace_id}/service_accounts/{service_account_id}`

**Requires an OAuth access token with the `org:admin` scope**, obtained from `ant auth login --scope org:admin` or a workload identity federation (WIF) rule. Admin API keys are not accepted. See [Manage WIF with the Admin API](https://platform.claude.com/docs/en/manage-claude/wif-admin-api?sdk=http).

Remove a service account from a workspace.

Removal is idempotent: the request returns 200 even if the membership was
already removed. A DELETE against the implicit default-workspace membership
also returns 200 but is a no-op, so the membership persists. Deleting an
explicit default-workspace membership reverts the service account to the
implicit `workspace_user` membership. Requests against an archived workspace
return 400.
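
Because several different situations all return 200, it can help to see the rules as a lookup. The following is a minimal sketch that models them locally and makes no API call. The function name `removal_outcome`, its argument labels, and its output strings are hypothetical and are not part of the API.

```bash
# Hypothetical helper: a local model of the documented rules (no API call).
# Usage: removal_outcome <active|archived> <default|other> <explicit|implicit|none>
removal_outcome() {
  case "$1:$2:$3" in
    archived:*)              echo "400 rejected" ;;
    active:default:implicit) echo "200 no-op, membership persists" ;;
    active:default:explicit) echo "200 reverts to implicit workspace_user" ;;
    active:other:explicit)   echo "200 removed" ;;
    active:other:none)       echo "200 already removed" ;;
    # Combinations this page does not describe are reported as failures.
    *) echo "not described: $1 $2 $3" >&2; return 1 ;;
  esac
}

removal_outcome active default implicit  # prints: 200 no-op, membership persists
```

A 200 status alone therefore does not show that the service account lost access to the workspace.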

## Path parameters

- `workspace_id: string`

  ID of the workspace.

- `service_account_id: string`

  ID of the service account.
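
Both parameters are plain strings and are easy to swap by accident. This sketch builds the request URL and checks each value first, assuming the path takes the tagged `wrkspc_...` and `svac_...` forms described under Returns. The function name `membership_url` and the sample IDs are hypothetical.

```bash
# Hypothetical helper: print the endpoint URL for a workspace and service account.
# Usage: membership_url <workspace_id> <service_account_id>
membership_url() {
  # Assumption: IDs carry the wrkspc_ and svac_ prefixes followed by at least one character.
  case "$1" in
    wrkspc_?*) ;;
    *) echo "expected a wrkspc_ ID, got: $1" >&2; return 1 ;;
  esac
  case "$2" in
    svac_?*) ;;
    *) echo "expected a svac_ ID, got: $2" >&2; return 1 ;;
  esac
  printf 'https://api.anthropic.com/v1/organizations/workspaces/%s/service_accounts/%s\n' "$1" "$2"
}

# Hypothetical placeholder IDs.
membership_url wrkspc_example svac_example
```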

## Headers

- `"anthropic-version": optional string`

  The version of the Claude API you want to use.

  See [versioning and version history](https://platform.claude.com/docs/en/api/versioning?sdk=http) for details.

- `"anthropic-beta": optional array of AnthropicBeta`

  Optional header to specify the beta version(s) you want to use.

  - `string`

  - `"computer-use-2024-10-22"`

  - `"computer-use-2025-01-24"`

  - `"output-128k-2025-02-19"`

  - `"mcp-client-2025-04-04"`

  - `"mcp-client-2025-11-20"`

  - `"dev-full-thinking-2025-05-14"`

  - `"interleaved-thinking-2025-05-14"`

  - `"code-execution-2025-05-22"`

  - `"context-1m-2025-08-07"`

  - `"context-management-2025-06-27"`

  - `"model-context-window-exceeded-2025-08-26"`

  - `"fast-mode-2026-02-01"`

  - `"output-300k-2026-03-24"`

  - `"user-profiles-2026-03-24"`

  - `"user-profiles-2026-08-18"`

  - `"user-profiles-2026-09-04"`

  - `"advisor-tool-2026-03-01"`

  - `"managed-agents-2026-04-01"`

  - `"dreaming-2026-04-21"`

  - `"thinking-token-count-2026-05-13"`

  - `"server-side-fallback-2026-06-01"`

  - `"server-side-fallback-2026-07-01"`

  - `"fallback-credit-2026-06-01"`

  - `"fallback-credit-2026-07-01"`

  - `"agent-memory-2026-07-22"`

  - `"mid-conversation-tool-changes-2026-07-01"`

  - `"compact-2026-01-12"`

  - `"computer-use-2025-11-24"`

  - `"mcp-tunnels-2026-06-22"`

  - `"structured-outputs-2025-11-13"`

  - `"task-budgets-2026-03-13"`

  - `"thinking-display-updates-2026-08-18"`

  - `"mid-conversation-output-config-2026-07-01"`

  - `"thinking-binding-controls-2026-08-01"`

  - `"mid-conversation-system-clear-at-2026-08-21"`

  - `"compact-2026-09-04"`

  - `"inline-tools-2026-09-15"`

  - `"mcp-client-2026-09-15"`

  - `"ce-plugins-2026-09-01"`

  - `"spend-limit-reads-2026-09-26"`

  - `"telemetry-destinations-2026-08-11"`

  - `"webhooks-2026-10-07"`

  - `"admin-user-sign-out-2026-10-08"`

  - `"message-threads-2026-08-12"`

  - `"analytics-usage-cost-2026-08-24"`

  - `"experimental-claude-tag-2026-10-21"`

  - `"admin-ip-allowlist-2026-10-22"`

  - `"ce-claude-code-managed-settings-2026-10-06"`

  - `"ce-connectors-2026-09-16"`

  - `"ce-project-tags-2026-10-09"`

  - `"efs-2026-10-01"`

  - `"google-managed-data-controls-2026-09-01"`

  - `"mcp-client-2026-11-21"`

  - `"platform-efs-attestation-2026-11-05"`

  - `"resumption-2026-10-08"`

  - `"thinking-display-titles-2026-12-01"`

  - `"user-profiles-billing-2026-10-01"`
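
The `anthropic-beta` header is typed as an array but travels as text. This minimal sketch assumes multiple values are sent as one comma-separated header value. The function name `beta_header` is hypothetical, and the two values are taken from the list above purely for illustration; this page does not say that either is needed for this endpoint.

```bash
# Hypothetical helper: join one or more beta names into a single header line.
# Assumption: multiple values are comma-separated.
beta_header() {
  [ "$#" -gt 0 ] || return 1
  # The subshell keeps the IFS change from leaking into the caller.
  ( IFS=,; printf 'anthropic-beta: %s\n' "$*" )
}

beta_header compact-2026-01-12 webhooks-2026-10-07
# prints: anthropic-beta: compact-2026-01-12,webhooks-2026-10-07
```

The result can be passed to curl as `-H "$(beta_header ...)"`.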

## Returns

- `type: "service_account_workspace_member_deleted"`

  default: `service_account_workspace_member_deleted`

- `service_account_id: string`

  Tagged service account ID (`svac_...`) named in the delete request. Removal is idempotent; see the endpoint description for the implicit-membership no-op.

- `workspace_id: string`

  Tagged workspace ID (`wrkspc_...`) named in the delete request.
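
Since the response echoes the IDs named in the request, a script can check that they match what it sent. This is a sketch that assumes the flat, string-only response shape above; the helpers `json_string` and `response_matches` and the sample IDs are hypothetical. The `sed` extraction is a stand-in for a real JSON parser such as `jq` and does not handle escaped quotes.

```bash
# Hypothetical helper: print the first string value found for a key.
# Assumption: flat JSON with no escaped quotes inside values.
json_string() {
  printf '%s\n' "$1" |
    sed -n "s/.*\"$2\"[[:space:]]*:[[:space:]]*\"\([^\"]*\)\".*/\1/p" |
    head -n 1
}

# Hypothetical helper: succeed only if the type and both IDs are as expected.
# Usage: response_matches <body> <workspace_id> <service_account_id>
response_matches() {
  [ "$(json_string "$1" type)" = "service_account_workspace_member_deleted" ] &&
    [ "$(json_string "$1" workspace_id)" = "$2" ] &&
    [ "$(json_string "$1" service_account_id)" = "$3" ]
}

# Hypothetical sample body with placeholder IDs.
body='{"service_account_id":"svac_example","type":"service_account_workspace_member_deleted","workspace_id":"wrkspc_example"}'
if response_matches "$body" wrkspc_example svac_example; then
  echo "response matches request"
fi
```

A match confirms which membership the request targeted, not that a membership was actually deleted.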

## Errors

Each code below is the value of `error.details.error_code` in the response body. In addition to these codes, any method can return the general [HTTP errors](https://platform.claude.com/docs/en/api/errors?sdk=http).

- `sandbox_egress_restricted` (HTTP status 403)

  The request came from a Claude sandbox with restricted network access, and such sandboxes are not allowed to make this request. Send it from outside the sandbox, or from a sandbox with unrestricted network access.
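
A caller can branch on the HTTP status together with the error code. The sketch below assumes `error_code` appears at most once in the body, and it uses `sed` in place of a JSON parser. The function name `describe_failure`, its messages, and the trimmed sample body are hypothetical.

```bash
# Hypothetical helper: turn a failed response into a short hint.
# Usage: describe_failure <http_status> <body>
describe_failure() {
  # Assumption: the only "error_code" key is error.details.error_code.
  code=$(printf '%s\n' "$2" |
    sed -n 's/.*"error_code"[[:space:]]*:[[:space:]]*"\([^"]*\)".*/\1/p' |
    head -n 1)
  case "$1:$code" in
    403:sandbox_egress_restricted) echo "resend from outside the restricted sandbox" ;;
    # An archived workspace is one documented cause of a 400.
    400:*) echo "bad request, the workspace may be archived" ;;
    *)     echo "HTTP $1, see the general HTTP errors" ;;
  esac
}

# Hypothetical body, trimmed to the documented field.
describe_failure 403 '{"error":{"details":{"error_code":"sandbox_egress_restricted"}}}'
# prints: resend from outside the restricted sandbox
```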

## Example

```bash
curl https://api.anthropic.com/v1/organizations/workspaces/$WORKSPACE_ID/service_accounts/$SERVICE_ACCOUNT_ID \
    -X DELETE \
    -H 'anthropic-version: 2026-10-21' \
    -H "Authorization: Bearer $ANTHROPIC_API_KEY"
```

### Response (200)

```json
{
  "service_account_id": "service_account_id",
  "type": "service_account_workspace_member_deleted",
  "workspace_id": "workspace_id"
}
```
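
For scripted use, the same request can be wrapped so that the exit status reflects the HTTP status. This is a minimal sketch; the function name `remove_member` and the variable `ANTHROPIC_OAUTH_TOKEN` (an `org:admin` OAuth access token) are hypothetical names, and the response body is discarded.

```bash
# Hypothetical helper: send the DELETE and succeed only on HTTP 200.
# Usage: remove_member <workspace_id> <service_account_id>
# Assumption: ANTHROPIC_OAUTH_TOKEN holds an org:admin OAuth access token.
remove_member() {
  # -o /dev/null drops the body; -w prints only the HTTP status code.
  http_status=$(curl -sS -o /dev/null -w '%{http_code}' -X DELETE \
    -H 'anthropic-version: 2026-10-21' \
    -H "Authorization: Bearer ${ANTHROPIC_OAUTH_TOKEN:?must be set}" \
    "https://api.anthropic.com/v1/organizations/workspaces/$1/service_accounts/$2") || return 1

  if [ "$http_status" = "200" ]; then
    echo "request accepted for $2 in $1"
  else
    echo "request failed with HTTP $http_status" >&2
    return 1
  fi
}
```

Call it as `remove_member "$WORKSPACE_ID" "$SERVICE_ACCOUNT_ID"`. Because removal is idempotent, repeating the call after a network failure should be safe.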