---
title: Delete Session (Amazon Bedrock)
url: https://platform.claude.com/docs/en/api/beta/bedrock/sessions/delete
---

# Delete Session (Amazon Bedrock)

**DELETE** `/anthropic/v1/sessions/{session_id}`

Permanently deletes the session identified by `session_id`.

## Path parameters

- `session_id: string`

  Unique identifier of the session to delete.

## Headers

- `"anthropic-version": optional string`

  The version of the Claude API to use.

  For details, see [versioning and version history](https://platform.claude.com/docs/en/api/versioning?sdk=http).

- `"anthropic-beta": optional array of AnthropicBeta`

  This endpoint is in beta. Although the header is typed as optional, requests to this endpoint must include `managed-agents-2026-04-01` in it.

  - `string`

  - `"computer-use-2024-10-22"`

  - `"computer-use-2025-01-24"`

  - `"output-128k-2025-02-19"`

  - `"mcp-client-2025-04-04"`

  - `"mcp-client-2025-11-20"`

  - `"dev-full-thinking-2025-05-14"`

  - `"interleaved-thinking-2025-05-14"`

  - `"code-execution-2025-05-22"`

  - `"context-1m-2025-08-07"`

  - `"context-management-2025-06-27"`

  - `"model-context-window-exceeded-2025-08-26"`

  - `"fast-mode-2026-02-01"`

  - `"output-300k-2026-03-24"`

  - `"user-profiles-2026-03-24"`

  - `"user-profiles-2026-08-18"`

  - `"user-profiles-2026-09-04"`

  - `"advisor-tool-2026-03-01"`

  - `"managed-agents-2026-04-01"`

  - `"dreaming-2026-04-21"`

  - `"thinking-token-count-2026-05-13"`

  - `"server-side-fallback-2026-06-01"`

  - `"server-side-fallback-2026-07-01"`

  - `"fallback-credit-2026-06-01"`

  - `"fallback-credit-2026-07-01"`

  - `"agent-memory-2026-07-22"`

  - `"mid-conversation-tool-changes-2026-07-01"`

  - `"compact-2026-01-12"`

  - `"computer-use-2025-11-24"`

  - `"mcp-tunnels-2026-06-22"`

  - `"structured-outputs-2025-11-13"`

  - `"task-budgets-2026-03-13"`

  - `"thinking-display-updates-2026-08-18"`

  - `"mid-conversation-output-config-2026-07-01"`

  - `"thinking-binding-controls-2026-08-01"`

  - `"mid-conversation-system-clear-at-2026-08-21"`

  - `"compact-2026-09-04"`

  - `"inline-tools-2026-09-15"`

  - `"mcp-client-2026-09-15"`

  - `"ce-plugins-2026-09-01"`

  - `"spend-limit-reads-2026-09-26"`

  - `"telemetry-destinations-2026-08-11"`

  - `"webhooks-2026-10-07"`

  - `"admin-user-sign-out-2026-10-08"`

  - `"message-threads-2026-08-12"`

  - `"analytics-usage-cost-2026-08-24"`

  - `"experimental-claude-tag-2026-10-21"`

  - `"admin-ip-allowlist-2026-10-22"`

  - `"ce-claude-code-managed-settings-2026-10-06"`

  - `"ce-connectors-2026-09-16"`

  - `"ce-project-tags-2026-10-09"`

  - `"efs-2026-10-01"`

  - `"google-managed-data-controls-2026-09-01"`

  - `"mcp-client-2026-11-21"`

  - `"platform-efs-attestation-2026-11-05"`

  - `"resumption-2026-10-08"`

  - `"thinking-display-titles-2026-12-01"`

  - `"user-profiles-billing-2026-10-01"`
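
Because `anthropic-beta` is an array that must contain `managed-agents-2026-04-01`, a small helper can keep that value from being dropped. This is a minimal sketch: `beta_header` is a hypothetical name, and it assumes multiple betas are sent as a single comma-separated header value.

```bash
# Hypothetical helper: prints an anthropic-beta header line that always
# starts with the beta this endpoint requires.
# Assumption: multiple betas are sent as one comma-separated value.
beta_header() {
  required="managed-agents-2026-04-01"
  value="$required"
  for beta in "$@"; do
    # Skip the required beta if the caller passes it again.
    [ "$beta" = "$required" ] || value="$value,$beta"
  done
  printf 'anthropic-beta: %s\n' "$value"
}

beta_header
# anthropic-beta: managed-agents-2026-04-01
beta_header "context-management-2025-06-27"
# anthropic-beta: managed-agents-2026-04-01,context-management-2025-06-27
```

The output can be passed to curl as `-H "$(beta_header)"`.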

## Returns

- `BetaManagedAgentsDeletedSession object`

  Confirmation that a `session` has been permanently deleted.

  - `type: "session_deleted"`

  - `session_id: string`

    ID of the deleted session.

  - `id: string`

    **Deprecated**: Use `session_id` instead.
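
One way to consume this object is to check `type`, read `session_id`, and fall back to the deprecated `id` only when `session_id` is missing. In this sketch, `json_field` and `deleted_session_id` are hypothetical helpers, and they assume a flat JSON object with unescaped string values and each key on the same line as its value.

```bash
# Hypothetical helper: prints the string value of key $1 in JSON text $2.
# Assumption: flat object, unescaped string values, key and value on one line.
json_field() {
  printf '%s\n' "$2" |
    sed -n "s/.*\"$1\"[[:space:]]*:[[:space:]]*\"\([^\"]*\)\".*/\1/p"
}

# Hypothetical helper: prints the deleted session's ID, or returns 1
# if the body is not a deletion confirmation.
deleted_session_id() {
  [ "$(json_field type "$1")" = "session_deleted" ] || return 1
  sid=$(json_field session_id "$1")
  # Fall back to the deprecated field only when session_id is absent.
  [ -n "$sid" ] || sid=$(json_field id "$1")
  printf '%s\n' "$sid"
}

response='{"session_id": "sesn_011CZkZAtmR3yMPDzynEDxu7", "type": "session_deleted"}'
deleted_session_id "$response"
# sesn_011CZkZAtmR3yMPDzynEDxu7
```

The `sed` approach avoids extra dependencies but is not a general JSON parser. Where `jq` is available, `jq -r '.session_id // .id'` expresses the same fallback more robustly.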

## Example

```bash
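# --aws-sigv4 requires curl 7.75.0 or later.
# The x-amz-security-token header applies only to temporary AWS credentials.
curl "https://bedrock.${AWS_REGION}.amazonaws.com/anthropic/v1/sessions/${SESSION_ID}" \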
    -X DELETE \
    -H 'anthropic-version: 2026-10-21' \
    -H 'anthropic-beta: managed-agents-2026-04-01' \
    --aws-sigv4 "aws:amz:$AWS_REGION:bedrock" \
    --user "$AWS_ACCESS_KEY_ID:$AWS_SECRET_ACCESS_KEY" \
    -H "x-amz-security-token: $AWS_SESSION_TOKEN"
```
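
For scripts, the same request can be wrapped so that it rejects an empty session ID, sends `x-amz-security-token` only when a session token is set, and reports HTTP errors through the exit status. This is a sketch rather than an official client: `delete_session` is a hypothetical name, and it assumes the AWS region and credentials are available in the environment variables used above.

```bash
# Hypothetical wrapper around the DELETE request.
# Assumption: AWS_REGION, AWS_ACCESS_KEY_ID, and AWS_SECRET_ACCESS_KEY are set.
delete_session() {
  session_id="${1:-}"
  if [ -z "$session_id" ]; then
    echo "usage: delete_session SESSION_ID" >&2
    return 2
  fi

  # Reuse the positional parameters as the list of header arguments.
  set -- -H 'anthropic-version: 2026-10-21' \
         -H 'anthropic-beta: managed-agents-2026-04-01'

  # Only temporary credentials carry a session token.
  if [ -n "${AWS_SESSION_TOKEN:-}" ]; then
    set -- "$@" -H "x-amz-security-token: $AWS_SESSION_TOKEN"
  fi

  # --fail makes curl exit with status 22 on HTTP responses of 400 or above.
  curl --silent --show-error --fail -X DELETE "$@" \
    --aws-sigv4 "aws:amz:$AWS_REGION:bedrock" \
    --user "$AWS_ACCESS_KEY_ID:$AWS_SECRET_ACCESS_KEY" \
    "https://bedrock.${AWS_REGION}.amazonaws.com/anthropic/v1/sessions/${session_id}"
}
```

Call it as `delete_session "$SESSION_ID" || echo "delete failed" >&2`. Deletion is permanent, so confirm the ID before running it.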

### Response (200)

```json
{
  "id": "sesn_011CZkZAtmR3yMPDzynEDxu7",
  "session_id": "sesn_011CZkZAtmR3yMPDzynEDxu7",
  "type": "session_deleted"
}
```