---
title: Delete Session
url: https://platform.claude.com/docs/en/api/beta/sessions/delete
---

# Delete Session

See the [Amazon Bedrock version](/docs/en/api/http/beta/bedrock/sessions/delete.md) of this page.

**DELETE** `/v1/sessions/{session_id}`

Permanently deletes a session and returns a confirmation object.

## Path parameters

- `session_id: string`

  ID of the session to delete (for example, `sesn_011CZkZAtmR3yMPDzynEDxu7`).

## Headers

- `"anthropic-version": optional string`

  The version of the Claude API you want to use.

  Read more about [versioning and our version history](https://platform.claude.com/docs/en/api/versioning?sdk=http).

- `"anthropic-beta": optional array of AnthropicBeta`

  Although the header is typed as optional, this endpoint is in beta, so requests must include `managed-agents-2026-04-01` in it.

  - `string`

  - `"computer-use-2024-10-22"`

  - `"computer-use-2025-01-24"`

  - `"output-128k-2025-02-19"`

  - `"mcp-client-2025-04-04"`

  - `"mcp-client-2025-11-20"`

  - `"dev-full-thinking-2025-05-14"`

  - `"interleaved-thinking-2025-05-14"`

  - `"code-execution-2025-05-22"`

  - `"context-1m-2025-08-07"`

  - `"context-management-2025-06-27"`

  - `"model-context-window-exceeded-2025-08-26"`

  - `"fast-mode-2026-02-01"`

  - `"output-300k-2026-03-24"`

  - `"user-profiles-2026-03-24"`

  - `"user-profiles-2026-08-18"`

  - `"user-profiles-2026-09-04"`

  - `"advisor-tool-2026-03-01"`

  - `"managed-agents-2026-04-01"`

  - `"dreaming-2026-04-21"`

  - `"thinking-token-count-2026-05-13"`

  - `"server-side-fallback-2026-06-01"`

  - `"server-side-fallback-2026-07-01"`

  - `"fallback-credit-2026-06-01"`

  - `"fallback-credit-2026-07-01"`

  - `"agent-memory-2026-07-22"`

  - `"mid-conversation-tool-changes-2026-07-01"`

  - `"compact-2026-01-12"`

  - `"computer-use-2025-11-24"`

  - `"mcp-tunnels-2026-06-22"`

  - `"structured-outputs-2025-11-13"`

  - `"task-budgets-2026-03-13"`

  - `"thinking-display-updates-2026-08-18"`

  - `"mid-conversation-output-config-2026-07-01"`

  - `"thinking-binding-controls-2026-08-01"`

  - `"mid-conversation-system-clear-at-2026-08-21"`

  - `"compact-2026-09-04"`

  - `"inline-tools-2026-09-15"`

  - `"mcp-client-2026-09-15"`

  - `"ce-plugins-2026-09-01"`

  - `"spend-limit-reads-2026-09-26"`

  - `"telemetry-destinations-2026-08-11"`

  - `"webhooks-2026-10-07"`

  - `"admin-user-sign-out-2026-10-08"`

  - `"message-threads-2026-08-12"`

  - `"analytics-usage-cost-2026-08-24"`

  - `"experimental-claude-tag-2026-10-21"`

  - `"admin-ip-allowlist-2026-10-22"`

  - `"ce-claude-code-managed-settings-2026-10-06"`

  - `"ce-connectors-2026-09-16"`

  - `"ce-project-tags-2026-10-09"`

  - `"efs-2026-10-01"`

  - `"google-managed-data-controls-2026-09-01"`

  - `"mcp-client-2026-11-21"`

  - `"platform-efs-attestation-2026-11-05"`

  - `"resumption-2026-10-08"`

  - `"thinking-display-titles-2026-12-01"`

  - `"user-profiles-billing-2026-10-01"`

- `"anthropic-workspace-id": optional string`

  Optional header to select the Workspace for this request. The value is a Workspace ID (for example, `wrkspc_011CZkZaBF1tNoB5wlCeusgy`).

  Only needed for credentials that can act on more than one Workspace. A credential that belongs to a specific Workspace may omit it; if sent, it must match that Workspace.
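
The header rules above can be sketched as a small shell function that always sends the required beta and adds the Workspace header only when one is configured. The function name `build_headers` is hypothetical, the Workspace ID comes from the `ANTHROPIC_WORKSPACE_ID` environment variable, the version value is copied from this page's curl examples, and several betas are joined with commas in one header.

```bash
# Hypothetical helper: prints one "name: value" header per line.
# Usage: build_headers [extra-beta ...]
build_headers() {
  # This beta is required for the endpoint, so it always comes first.
  local betas="managed-agents-2026-04-01"
  local beta
  for beta in "$@"; do
    # Multiple betas are sent as a comma-separated list.
    betas="$betas,$beta"
  done

  printf 'anthropic-version: 2026-10-21\n'
  printf 'anthropic-beta: %s\n' "$betas"

  # Leave ANTHROPIC_WORKSPACE_ID unset for credentials that belong to a single Workspace.
  if [ -n "${ANTHROPIC_WORKSPACE_ID:-}" ]; then
    printf 'anthropic-workspace-id: %s\n' "$ANTHROPIC_WORKSPACE_ID"
  fi
}
```

With curl 7.55.0 or later, the output can be written to a file (`build_headers > headers.txt`) and passed as `-H @headers.txt`.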

## Returns

- `BetaManagedAgentsDeletedSession object`

  Confirmation that a `session` has been permanently deleted.

  - `type: "session_deleted"`

  - `session_id: string`

    ID of the deleted session.

  - `id: string`

    **Deprecated**: Use `session_id` instead.
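
One way to consume this object is to check `type`, then read `session_id` and fall back to the deprecated `id` only if `session_id` is missing. This is a minimal sketch, assuming the body is a flat JSON object whose values are plain strings without escaped quotes; `json_string_field` and `deleted_session_id` are hypothetical names.

```bash
# Hypothetical helper: extracts a string field from a JSON object.
# Assumption: the object is flat and values contain no escaped quotes.
json_string_field() {
  printf '%s' "$1" | tr -d '\n' |
    sed -n "s/.*\"$2\"[[:space:]]*:[[:space:]]*\"\([^\"]*\)\".*/\1/p"
}

# Hypothetical helper: prints the deleted session's ID, or returns 1.
deleted_session_id() {
  local body="$1" sid
  # Reject anything that is not a deletion confirmation.
  [ "$(json_string_field "$body" type)" = "session_deleted" ] || return 1

  sid="$(json_string_field "$body" session_id)"
  # Use the deprecated field only when session_id is absent or empty.
  [ -n "$sid" ] || sid="$(json_string_field "$body" id)"
  [ -n "$sid" ] || return 1
  printf '%s\n' "$sid"
}
```

Where `jq` is available, a real JSON parser is more robust: `jq -er 'select(.type == "session_deleted") | .session_id // .id'`.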

## Example

```bash
# Requires SESSION_ID and ANTHROPIC_API_KEY to be set.
curl "https://api.anthropic.com/v1/sessions/$SESSION_ID" \
    -X DELETE \
    -H 'anthropic-version: 2026-10-21' \
    -H 'anthropic-beta: managed-agents-2026-04-01' \
    -H "Authorization: Bearer $ANTHROPIC_API_KEY"
```

### Response (200)

```json
{
  "id": "sesn_011CZkZAtmR3yMPDzynEDxu7",
  "session_id": "sesn_011CZkZAtmR3yMPDzynEDxu7",
  "type": "session_deleted"
}
```
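
By default, curl exits with status 0 even when the server returns an HTTP error, so a script may want to check the status code itself. The sketch below wraps the same request in a hypothetical `delete_session` function and treats any status other than 200, the response shown above, as a failure.

```bash
# Hypothetical wrapper around the request above.
# Prints the response body on HTTP 200; otherwise reports the error and returns 1.
delete_session() {
  local session_id="$1" response http_code body

  # -w appends the HTTP status code on its own final line.
  response="$(curl -sS -w '\n%{http_code}' \
    "https://api.anthropic.com/v1/sessions/$session_id" \
    -X DELETE \
    -H 'anthropic-version: 2026-10-21' \
    -H 'anthropic-beta: managed-agents-2026-04-01' \
    -H "Authorization: Bearer $ANTHROPIC_API_KEY")" || return 1

  http_code="$(printf '%s\n' "$response" | tail -n 1)"
  body="$(printf '%s\n' "$response" | sed '$d')"

  # 200 is the response shown in this page's example.
  if [ "$http_code" = "200" ]; then
    printf '%s\n' "$body"
  else
    printf 'delete failed (HTTP %s): %s\n' "$http_code" "$body" >&2
    return 1
  fi
}
```

Because deletion is permanent, it is worth stopping on failure rather than continuing, for example `delete_session "$SESSION_ID" || exit 1`.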

## Example (Claude Platform on AWS)

```bash
# Signs the request with AWS Signature Version 4.
curl "https://aws-external-anthropic.$AWS_REGION.api.aws/v1/sessions/$SESSION_ID" \
    -X DELETE \
    -H 'anthropic-version: 2026-10-21' \
    -H 'anthropic-beta: managed-agents-2026-04-01' \
    --aws-sigv4 "aws:amz:$AWS_REGION:aws-external-anthropic" \
    --user "$AWS_ACCESS_KEY_ID:$AWS_SECRET_ACCESS_KEY" \
    -H "x-amz-security-token: $AWS_SESSION_TOKEN" \
    -H "anthropic-workspace-id: $ANTHROPIC_AWS_WORKSPACE_ID"
```
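
AWS issues a session token only with temporary credentials, so a script that also runs with long-term access keys may need to make that header conditional. This sketch uses a hypothetical `delete_session_aws` function and assumes the endpoint accepts signed requests without `x-amz-security-token` when the credentials have no session token.

```bash
# Hypothetical wrapper around the AWS request above.
delete_session_aws() {
  local session_id="$1"

  # Reuse the positional parameters as the list of curl arguments.
  set -- -X DELETE \
    -H 'anthropic-version: 2026-10-21' \
    -H 'anthropic-beta: managed-agents-2026-04-01' \
    --aws-sigv4 "aws:amz:$AWS_REGION:aws-external-anthropic" \
    --user "$AWS_ACCESS_KEY_ID:$AWS_SECRET_ACCESS_KEY" \
    -H "anthropic-workspace-id: $ANTHROPIC_AWS_WORKSPACE_ID"

  # Assumption: the token header is needed only for temporary credentials.
  if [ -n "${AWS_SESSION_TOKEN:-}" ]; then
    set -- "$@" -H "x-amz-security-token: $AWS_SESSION_TOKEN"
  fi

  curl "https://aws-external-anthropic.$AWS_REGION.api.aws/v1/sessions/$session_id" "$@"
}
```

The `--aws-sigv4` option requires curl 7.75.0 or later.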

## Example (Google Cloud, Anthropic managed)

```bash
# Authenticates with an access token from Application Default Credentials.
curl "https://claude.googleapis.com/v1/projects/$ANTHROPIC_GOOGLE_CLOUD_PROJECT/locations/global/workspaces/$ANTHROPIC_GOOGLE_CLOUD_WORKSPACE_ID/invoke/v1/sessions/$SESSION_ID" \
    -X DELETE \
    -H 'anthropic-version: 2026-10-21' \
    -H 'anthropic-beta: managed-agents-2026-04-01' \
    -H "Authorization: Bearer $(gcloud auth application-default print-access-token)"
```
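
All three examples end in the same `/v1/sessions/{session_id}` path but use different base URLs. A minimal sketch of selecting the URL by platform, where `session_url` and the labels `anthropic`, `aws`, and `google` are hypothetical and the base URLs are taken from the examples on this page:

```bash
# Hypothetical helper: prints the session URL for a platform.
# Usage: session_url <anthropic|aws|google> <session_id>
session_url() {
  local platform="$1" session_id="$2" base
  # The platform labels are illustrative, not values the API defines.
  case "$platform" in
    anthropic)
      base="https://api.anthropic.com"
      ;;
    aws)
      base="https://aws-external-anthropic.$AWS_REGION.api.aws"
      ;;
    google)
      base="https://claude.googleapis.com/v1/projects/$ANTHROPIC_GOOGLE_CLOUD_PROJECT/locations/global/workspaces/$ANTHROPIC_GOOGLE_CLOUD_WORKSPACE_ID/invoke"
      ;;
    *)
      printf 'unknown platform: %s\n' "$platform" >&2
      return 1
      ;;
  esac
  printf '%s/v1/sessions/%s\n' "$base" "$session_id"
}
```

The function covers only the URL; each platform still needs its own authentication options.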