---
title: Delete Session Resource
url: https://platform.claude.com/docs/en/api/beta/sessions/resources/delete
---

# Delete Session Resource

**DELETE** `/v1/sessions/{session_id}/resources/{resource_id}`

Deletes the resource identified by `resource_id` from the session identified by `session_id`.

## Path parameters

- `session_id: string`

  ID of the session that holds the resource.

- `resource_id: string`

  ID of the session resource to delete.
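
Both parameters are substituted directly into the path, so an unset shell variable silently produces a malformed URL. A minimal sketch that guards against this, assuming the IDs contain only URL-safe characters; the helper name `resource_path` and the value `example_session` are hypothetical.

```bash
# Hypothetical helper: print the request path for a session resource.
# Assumption: IDs are URL-safe, so no percent-encoding is applied.
resource_path() {
  session_id=${1:-}
  resource_id=${2:-}
  # Refuse to build a path with an empty segment.
  if [ -z "$session_id" ] || [ -z "$resource_id" ]; then
    echo "session_id and resource_id are required" >&2
    return 1
  fi
  printf '/v1/sessions/%s/resources/%s\n' "$session_id" "$resource_id"
}

# "example_session" is a placeholder, not a real session ID.
resource_path "example_session" "sesrsc_011CZkZBJq5dWxk9fVLNcPht"
```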

## Headers

- `"anthropic-version": optional string`

  The version of the Claude API you want to use.

  See [versioning and version history](https://platform.claude.com/docs/en/api/versioning?sdk=http) for details.

- `"anthropic-beta": optional array of AnthropicBeta`

  Although the header is typed as optional, this endpoint is in beta, so requests must include `managed-agents-2026-04-01` in this header.

  - `string`

  - `"computer-use-2024-10-22"`

  - `"computer-use-2025-01-24"`

  - `"output-128k-2025-02-19"`

  - `"mcp-client-2025-04-04"`

  - `"mcp-client-2025-11-20"`

  - `"dev-full-thinking-2025-05-14"`

  - `"interleaved-thinking-2025-05-14"`

  - `"code-execution-2025-05-22"`

  - `"context-1m-2025-08-07"`

  - `"context-management-2025-06-27"`

  - `"model-context-window-exceeded-2025-08-26"`

  - `"fast-mode-2026-02-01"`

  - `"output-300k-2026-03-24"`

  - `"user-profiles-2026-03-24"`

  - `"user-profiles-2026-08-18"`

  - `"user-profiles-2026-09-04"`

  - `"advisor-tool-2026-03-01"`

  - `"managed-agents-2026-04-01"`

  - `"dreaming-2026-04-21"`

  - `"thinking-token-count-2026-05-13"`

  - `"server-side-fallback-2026-06-01"`

  - `"server-side-fallback-2026-07-01"`

  - `"fallback-credit-2026-06-01"`

  - `"fallback-credit-2026-07-01"`

  - `"agent-memory-2026-07-22"`

  - `"mid-conversation-tool-changes-2026-07-01"`

  - `"compact-2026-01-12"`

  - `"computer-use-2025-11-24"`

  - `"mcp-tunnels-2026-06-22"`

  - `"structured-outputs-2025-11-13"`

  - `"task-budgets-2026-03-13"`

  - `"thinking-display-updates-2026-08-18"`

  - `"mid-conversation-output-config-2026-07-01"`

  - `"thinking-binding-controls-2026-08-01"`

  - `"mid-conversation-system-clear-at-2026-08-21"`

  - `"compact-2026-09-04"`

  - `"inline-tools-2026-09-15"`

  - `"mcp-client-2026-09-15"`

  - `"ce-plugins-2026-09-01"`

  - `"spend-limit-reads-2026-09-26"`

  - `"telemetry-destinations-2026-08-11"`

  - `"webhooks-2026-10-07"`

  - `"admin-user-sign-out-2026-10-08"`

  - `"message-threads-2026-08-12"`

  - `"analytics-usage-cost-2026-08-24"`

  - `"experimental-claude-tag-2026-10-21"`

  - `"admin-ip-allowlist-2026-10-22"`

  - `"ce-claude-code-managed-settings-2026-10-06"`

  - `"ce-connectors-2026-09-16"`

  - `"ce-project-tags-2026-10-09"`

  - `"efs-2026-10-01"`

  - `"google-managed-data-controls-2026-09-01"`

  - `"mcp-client-2026-11-21"`

  - `"platform-efs-attestation-2026-11-05"`

  - `"resumption-2026-10-08"`

  - `"thinking-display-titles-2026-12-01"`

  - `"user-profiles-billing-2026-10-01"`

- `"anthropic-workspace-id": optional string`

  Optional header to select the Workspace for this request. The value is a Workspace ID (for example, `wrkspc_011CZkZaBF1tNoB5wlCeusgy`).

  Required only for credentials that can act on more than one Workspace. A credential that belongs to a specific Workspace may omit the header; if the header is sent, its value must match that Workspace.
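
The header rules above can be sketched as a small function that always sends the required beta value and adds the Workspace header only when an ID is supplied. The helper name `request_headers` is hypothetical, the version value is taken from the examples on this page, and authentication headers are left out because they differ by platform.

```bash
# Hypothetical helper: print one header per line (authentication not included).
request_headers() {
  workspace_id=${1:-}
  printf '%s\n' 'anthropic-version: 2026-10-21'
  # Required while this endpoint is in beta.
  printf '%s\n' 'anthropic-beta: managed-agents-2026-04-01'
  # Sent only when the caller passes a Workspace ID.
  if [ -n "$workspace_id" ]; then
    printf 'anthropic-workspace-id: %s\n' "$workspace_id"
  fi
}

request_headers "wrkspc_011CZkZaBF1tNoB5wlCeusgy"
```

With curl 7.55.0 or later, the output can be piped into a request using `-H @-`, which reads one header per line from standard input.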

## Returns

- `BetaManagedAgentsDeleteSessionResource object`

  Confirmation of resource deletion.

  - `type: "session_resource_deleted"`

  - `session_resource_id: string`

    ID of the deleted session resource.

  - `id: string`

    **Deprecated**: Use `session_resource_id` instead; `id` always has the same value.
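
One way to consume this object is to check `type` first and then read `session_resource_id` rather than the deprecated `id`. A minimal sketch, assuming a flat response whose string values contain no escaped quotes; the helpers `json_string_field` and `deleted_resource_id` are hypothetical.

```bash
# Hypothetical helper: print the value of a string field from JSON on stdin.
# Assumption: flat JSON, key and value on the same line, no escaped quotes.
json_string_field() {
  sed -n "s/.*\"$1\"[[:space:]]*:[[:space:]]*\"\([^\"]*\)\".*/\1/p" | head -n 1
}

# Hypothetical helper: print the deleted ID, or fail if the type is unexpected.
deleted_resource_id() {
  body=$1
  kind=$(printf '%s\n' "$body" | json_string_field type)
  [ "$kind" = "session_resource_deleted" ] || return 1
  printf '%s\n' "$body" | json_string_field session_resource_id
}

response='{
  "id": "sesrsc_011CZkZBJq5dWxk9fVLNcPht",
  "session_resource_id": "sesrsc_011CZkZBJq5dWxk9fVLNcPht",
  "type": "session_resource_deleted"
}'
deleted_resource_id "$response"
```

The `sed` pattern avoids extra dependencies; a real JSON parser such as `jq` is the safer choice for anything beyond a flat object.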

## Example

```bash
# Requires SESSION_ID, RESOURCE_ID, and ANTHROPIC_API_KEY to be set.
curl "https://api.anthropic.com/v1/sessions/$SESSION_ID/resources/$RESOURCE_ID" \
    -X DELETE \
    -H 'anthropic-version: 2026-10-21' \
    -H 'anthropic-beta: managed-agents-2026-04-01' \
    -H "Authorization: Bearer $ANTHROPIC_API_KEY"
```

### Response (200)

```json
{
  "id": "sesrsc_011CZkZBJq5dWxk9fVLNcPht",
  "session_resource_id": "sesrsc_011CZkZBJq5dWxk9fVLNcPht",
  "type": "session_resource_deleted"
}
```
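
By default, curl exits with status 0 even when the server returns an HTTP error, so a script needs to inspect the status code itself. A minimal sketch that wraps the request above, assuming any status other than 200 should count as a failure; the helper name `delete_session_resource` is hypothetical.

```bash
# Hypothetical helper: delete a resource and succeed only on HTTP 200.
# Usage: delete_session_resource SESSION_ID RESOURCE_ID
delete_session_resource() {
  # Discard the body and capture only the status code.
  http_status=$(curl -sS -o /dev/null -w '%{http_code}' \
    "https://api.anthropic.com/v1/sessions/$1/resources/$2" \
    -X DELETE \
    -H 'anthropic-version: 2026-10-21' \
    -H 'anthropic-beta: managed-agents-2026-04-01' \
    -H "Authorization: Bearer $ANTHROPIC_API_KEY") || return 1
  # Assumption: every non-200 status is treated as a failure.
  if [ "$http_status" != "200" ]; then
    echo "delete failed with HTTP $http_status" >&2
    return 1
  fi
}
```

Call it as `delete_session_resource "$SESSION_ID" "$RESOURCE_ID"` and branch on its exit status.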

## Example (Claude Platform on AWS)

```bash
# Signs the request with AWS SigV4 (--aws-sigv4 requires curl 7.75.0 or later).
curl "https://aws-external-anthropic.$AWS_REGION.api.aws/v1/sessions/$SESSION_ID/resources/$RESOURCE_ID" \
    -X DELETE \
    -H 'anthropic-version: 2026-10-21' \
    -H 'anthropic-beta: managed-agents-2026-04-01' \
    --aws-sigv4 "aws:amz:$AWS_REGION:aws-external-anthropic" \
    --user "$AWS_ACCESS_KEY_ID:$AWS_SECRET_ACCESS_KEY" \
    -H "x-amz-security-token: $AWS_SESSION_TOKEN" \
    -H "anthropic-workspace-id: $ANTHROPIC_AWS_WORKSPACE_ID"
```

## Example (Google Cloud, Anthropic managed)

```bash
# Authenticates with an access token from Application Default Credentials.
curl "https://claude.googleapis.com/v1/projects/$ANTHROPIC_GOOGLE_CLOUD_PROJECT/locations/global/workspaces/$ANTHROPIC_GOOGLE_CLOUD_WORKSPACE_ID/invoke/v1/sessions/$SESSION_ID/resources/$RESOURCE_ID" \
    -X DELETE \
    -H 'anthropic-version: 2026-10-21' \
    -H 'anthropic-beta: managed-agents-2026-04-01' \
    -H "Authorization: Bearer $(gcloud auth application-default print-access-token)"
```
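
The three request examples end in the same `/v1/sessions/{session_id}/resources/{resource_id}` path and differ in base URL and authentication. A minimal sketch that selects the base URL, using the hosts and environment variables from those examples; the helper name `base_url` and the labels `anthropic`, `aws`, and `google` are hypothetical.

```bash
# Hypothetical helper: print the base URL for a platform label.
# The labels (anthropic, aws, google) are illustrative, not API values.
base_url() {
  case ${1:-} in
    anthropic)
      printf '%s\n' 'https://api.anthropic.com'
      ;;
    aws)
      printf 'https://aws-external-anthropic.%s.api.aws\n' "$AWS_REGION"
      ;;
    google)
      printf 'https://claude.googleapis.com/v1/projects/%s/locations/global/workspaces/%s/invoke\n' \
        "$ANTHROPIC_GOOGLE_CLOUD_PROJECT" "$ANTHROPIC_GOOGLE_CLOUD_WORKSPACE_ID"
      ;;
    *)
      echo "unknown platform: ${1:-}" >&2
      return 1
      ;;
  esac
}

base_url anthropic
```

The full URL is then `"$(base_url aws)/v1/sessions/$SESSION_ID/resources/$RESOURCE_ID"`. Each platform's authentication options still have to be passed separately.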