---
title: Delete Skill
url: https://platform.claude.com/docs/en/api/beta/skills/delete
---

# Delete Skill

**DELETE** `/v1/skills/{skill_id}`

Deletes the Skill identified by `skill_id`.

## Path parameters

- `skill_id: string`

  Unique identifier of the Skill to delete.

  The format and length of IDs may change over time.
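
Because the ID format may change, it is safer to treat `skill_id` as an opaque string than to validate its prefix or length. A minimal sketch: `skill_url` is a hypothetical helper name.

```bash
# Hypothetical helper: build the request URL for a Skill ID.
# The ID is opaque, so there is no prefix or length check.
skill_url() {
  # Reject an empty ID so the path never collapses to /v1/skills/.
  if [ -z "${1:-}" ]; then
    echo "skill_url: empty Skill ID" >&2
    return 1
  fi
  printf 'https://api.anthropic.com/v1/skills/%s\n' "$1"
}

skill_url "skill_01JAbcdefghijklmnopqrstuvw"
# prints https://api.anthropic.com/v1/skills/skill_01JAbcdefghijklmnopqrstuvw
```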

## Headers

- `"anthropic-version": optional string`

  The version of the Claude API to use.

  Read more about [versioning and our version history](https://platform.claude.com/docs/en/api/versioning?sdk=http).

- `"anthropic-beta": optional array of AnthropicBeta`

  Optional header specifying one or more beta versions to use. Each element is one of the following:

  - `string`

  - `"computer-use-2024-10-22"`

  - `"computer-use-2025-01-24"`

  - `"output-128k-2025-02-19"`

  - `"mcp-client-2025-04-04"`

  - `"mcp-client-2025-11-20"`

  - `"dev-full-thinking-2025-05-14"`

  - `"interleaved-thinking-2025-05-14"`

  - `"code-execution-2025-05-22"`

  - `"context-1m-2025-08-07"`

  - `"context-management-2025-06-27"`

  - `"model-context-window-exceeded-2025-08-26"`

  - `"fast-mode-2026-02-01"`

  - `"output-300k-2026-03-24"`

  - `"user-profiles-2026-03-24"`

  - `"user-profiles-2026-08-18"`

  - `"user-profiles-2026-09-04"`

  - `"advisor-tool-2026-03-01"`

  - `"managed-agents-2026-04-01"`

  - `"dreaming-2026-04-21"`

  - `"thinking-token-count-2026-05-13"`

  - `"server-side-fallback-2026-06-01"`

  - `"server-side-fallback-2026-07-01"`

  - `"fallback-credit-2026-06-01"`

  - `"fallback-credit-2026-07-01"`

  - `"agent-memory-2026-07-22"`

  - `"mid-conversation-tool-changes-2026-07-01"`

  - `"compact-2026-01-12"`

  - `"computer-use-2025-11-24"`

  - `"mcp-tunnels-2026-06-22"`

  - `"structured-outputs-2025-11-13"`

  - `"task-budgets-2026-03-13"`

  - `"thinking-display-updates-2026-08-18"`

  - `"mid-conversation-output-config-2026-07-01"`

  - `"thinking-binding-controls-2026-08-01"`

  - `"mid-conversation-system-clear-at-2026-08-21"`

  - `"compact-2026-09-04"`

  - `"inline-tools-2026-09-15"`

  - `"mcp-client-2026-09-15"`

  - `"ce-plugins-2026-09-01"`

  - `"spend-limit-reads-2026-09-26"`

  - `"telemetry-destinations-2026-08-11"`

  - `"webhooks-2026-10-07"`

  - `"admin-user-sign-out-2026-10-08"`

  - `"message-threads-2026-08-12"`

  - `"analytics-usage-cost-2026-08-24"`

  - `"experimental-claude-tag-2026-10-21"`

  - `"admin-ip-allowlist-2026-10-22"`

  - `"ce-claude-code-managed-settings-2026-10-06"`

  - `"ce-connectors-2026-09-16"`

  - `"ce-project-tags-2026-10-09"`

  - `"efs-2026-10-01"`

  - `"google-managed-data-controls-2026-09-01"`

  - `"mcp-client-2026-11-21"`

  - `"platform-efs-attestation-2026-11-05"`

  - `"resumption-2026-10-08"`

  - `"thinking-display-titles-2026-12-01"`

  - `"user-profiles-billing-2026-10-01"`

- `"anthropic-workspace-id": optional string`

  Optional header to select the Workspace for this request. The value is a Workspace ID (for example, `wrkspc_011CZkZaBF1tNoB5wlCeusgy`).

  Only needed for credentials that can act on more than one Workspace. A credential that belongs to a specific Workspace may omit it; if sent, it must match that Workspace.
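
The headers above can be assembled so that optional ones are sent only when they have a value. A minimal sketch: `build_headers` is a hypothetical helper, several betas are joined with commas in one `anthropic-beta` header, and the two beta names in the call are arbitrary picks from the list, not requirements of this method.

```bash
# Hypothetical helper: print one header per line.
# Usage: build_headers WORKSPACE_ID [BETA...]  (pass "" to omit the Workspace)
build_headers() {
  local workspace_id="$1"
  shift
  echo "anthropic-version: 2026-10-21"
  # Send the Workspace header only when an ID was given.
  if [ -n "$workspace_id" ]; then
    echo "anthropic-workspace-id: $workspace_id"
  fi
  # Multiple betas are comma-separated in a single header.
  if [ "$#" -gt 0 ]; then
    (IFS=,; echo "anthropic-beta: $*")
  fi
}

# Arbitrary beta names, for illustration only.
build_headers "wrkspc_011CZkZaBF1tNoB5wlCeusgy" \
    code-execution-2025-05-22 context-1m-2025-08-07
```

With curl 7.55.0 or later, the output can be piped into `curl -H @-`, which reads one header per line from standard input.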

## Returns

- `BetaDeletedSkill object`

  - `type: "skill_deleted"`

    Deleted object type.

    For Skills, this is always `"skill_deleted"`.

    default: `"skill_deleted"`

  - `skill_id: string`

    ID of the deleted Skill.

  - `id: string`

    **Deprecated**: Use `skill_id` instead; `id` always has the same value.

    Unique identifier for the Skill.

    The format and length of IDs may change over time.
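
One way to confirm a deletion is to check `type` and compare `skill_id` (not the deprecated `id`) against the ID you sent. A minimal sketch: `json_string_field` and `confirm_deleted` are hypothetical helpers, and the `sed` extraction assumes a flat object whose string values contain no escaped quotes.

```bash
# Hypothetical helper: print the string value of field $1 in JSON text $2.
# Assumption: flat object, no escaped quotes inside values.
json_string_field() {
  printf '%s' "$2" | tr -d '\n' |
    sed -n "s/.*\"$1\"[[:space:]]*:[[:space:]]*\"\([^\"]*\)\".*/\1/p"
}

# Hypothetical helper: succeed only if body $1 confirms deletion of Skill $2.
confirm_deleted() {
  [ "$(json_string_field type "$1")" = "skill_deleted" ] &&
    [ "$(json_string_field skill_id "$1")" = "$2" ]
}

body='{
  "id": "skill_01JAbcdefghijklmnopqrstuvw",
  "skill_id": "skill_01JAbcdefghijklmnopqrstuvw",
  "type": "skill_deleted"
}'

if confirm_deleted "$body" "skill_01JAbcdefghijklmnopqrstuvw"; then
  echo "deleted"  # prints "deleted"
fi
```

The `sed` approach keeps the sketch dependency-free; a real JSON parser such as `jq` is more robust.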

## Errors

In addition to the codes below, this method, like any other, can return the general [HTTP errors](https://platform.claude.com/docs/en/api/errors?sdk=http).

Each code below is the value of `error.details.error_code` in the response body.

- `claude_code_key_creator_not_member` (HTTP status 400)

  The API key belongs to the Claude Code workspace, and the user who created it is no longer a member of the organization or of that workspace.

- `organization_on_hold` (HTTP status 400)

  Anthropic has disabled the organization for trust and safety reasons. An organization disabled for any other reason, such as billing, does not receive this code. When present, `appeal_url` is the URL where the organization can appeal.
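
Both codes share HTTP status 400, so a client has to branch on `error_code` rather than on the status. A minimal sketch: `error_field` and `describe_error` are hypothetical helpers, the sample body is trimmed to the documented `error.details.error_code` path, and the lookup assumes each field name appears at most once in the body.

```bash
# Hypothetical helper: print the string value of field $1 anywhere in JSON text $2.
# Assumption: the field appears at most once and has no escaped quotes.
error_field() {
  printf '%s' "$2" | tr -d '\n' |
    sed -n "s/.*\"$1\"[[:space:]]*:[[:space:]]*\"\([^\"]*\)\".*/\1/p"
}

# Hypothetical helper: turn an error body into a one-line message.
describe_error() {
  local code appeal
  code=$(error_field error_code "$1")
  case "$code" in
    claude_code_key_creator_not_member)
      echo "Key creator is no longer a member"
      ;;
    organization_on_hold)
      # appeal_url is optional, so mention it only when present.
      appeal=$(error_field appeal_url "$1")
      echo "Organization on hold${appeal:+; appeal at $appeal}"
      ;;
    *)
      # Any other code, or none: treat as a general HTTP error.
      echo "General HTTP error"
      ;;
  esac
}

# Trimmed, illustrative body.
describe_error '{"error": {"details": {"error_code": "organization_on_hold"}}}'
# prints "Organization on hold"
```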

## Example

```bash
# Requires SKILL_ID and ANTHROPIC_API_KEY to be set.
curl "https://api.anthropic.com/v1/skills/$SKILL_ID" \
    -X DELETE \
    -H 'anthropic-version: 2026-10-21' \
    -H "Authorization: Bearer $ANTHROPIC_API_KEY"
```

### Response (200)

```json
{
  "id": "skill_01JAbcdefghijklmnopqrstuvw",
  "skill_id": "skill_01JAbcdefghijklmnopqrstuvw",
  "type": "skill_deleted"
}
```
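
By default, `curl` exits with status 0 even when the server returns an HTTP error, so a script should inspect the status code itself. A minimal sketch that wraps the request above: `delete_skill` is a hypothetical helper that checks for the 200 status of the response shown.

```bash
# Hypothetical helper: delete Skill $1, print the body, and fail on non-200.
# Requires ANTHROPIC_API_KEY to be set.
delete_skill() {
  local response status body
  # -w appends the HTTP status code on its own final line.
  response=$(curl -sS "https://api.anthropic.com/v1/skills/$1" \
      -X DELETE \
      -H 'anthropic-version: 2026-10-21' \
      -H "Authorization: Bearer $ANTHROPIC_API_KEY" \
      -w '\n%{http_code}') || return 1
  status=$(printf '%s\n' "$response" | tail -n 1)
  body=$(printf '%s\n' "$response" | sed '$d')
  # 200 is the status of the response shown above.
  if [ "$status" = "200" ]; then
    printf '%s\n' "$body"
  else
    printf 'HTTP %s: %s\n' "$status" "$body" >&2
    return 1
  fi
}
```

Calling `delete_skill "$SKILL_ID"` prints the response body on success; on failure it writes the status and error body to standard error and returns nonzero.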

## Example (Claude Platform on AWS)

```bash
# Signs the request with AWS SigV4 (--aws-sigv4 requires curl 7.75.0 or later).
curl "https://aws-external-anthropic.$AWS_REGION.api.aws/v1/skills/$SKILL_ID" \
    -X DELETE \
    -H 'anthropic-version: 2026-10-21' \
    --aws-sigv4 "aws:amz:$AWS_REGION:aws-external-anthropic" \
    --user "$AWS_ACCESS_KEY_ID:$AWS_SECRET_ACCESS_KEY" \
    -H "x-amz-security-token: $AWS_SESSION_TOKEN" \
    -H "anthropic-workspace-id: $ANTHROPIC_AWS_WORKSPACE_ID"
```

## Example (Google Cloud, Anthropic managed)

```bash
# Authenticates with an access token from Application Default Credentials.
curl "https://claude.googleapis.com/v1/projects/$ANTHROPIC_GOOGLE_CLOUD_PROJECT/locations/global/workspaces/$ANTHROPIC_GOOGLE_CLOUD_WORKSPACE_ID/invoke/v1/skills/$SKILL_ID" \
    -X DELETE \
    -H 'anthropic-version: 2026-10-21' \
    -H "Authorization: Bearer $(gcloud auth application-default print-access-token)"
```

## Example (Microsoft Foundry)

```bash
# Authenticates with a Foundry API key sent in the api-key header.
curl "https://$ANTHROPIC_FOUNDRY_RESOURCE.services.ai.azure.com/anthropic/v1/skills/$SKILL_ID" \
    -X DELETE \
    -H 'anthropic-version: 2026-10-21' \
    -H "api-key: $ANTHROPIC_FOUNDRY_API_KEY"
```