---
title: Delete Skill Version
url: https://platform.claude.com/docs/en/api/beta/skills/versions/delete
---

# Delete Skill Version

**DELETE** `/v1/skills/{skill_id}/versions/{version}`

Deletes a single version of a skill, identified by `skill_id` and `version`.

## Path parameters

- `skill_id: string`

  Unique identifier for the skill.

  The format and length of IDs may change over time.

- `version: string`

  Identifies the skill version by its version ID.

  Requests carrying the `skills-2025-10-02` beta header address versions by their Unix epoch timestamp instead (e.g., "1759178010641129").
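The value of `version` depends on which beta headers the request carries. A minimal sketch of that choice follows. The helpers `pick_version` and `skill_version_path` and the `example_*` IDs are hypothetical, and the sketch assumes multiple betas are passed as one comma-separated string.

```bash
# Hypothetical helper: choose the identifier to use for the {version} segment.
# $1 = anthropic-beta value (assumed comma-separated, may be empty)
# $2 = version ID, $3 = epoch timestamp of the same version
pick_version() {
  case ",$1," in
    *,skills-2025-10-02,*) printf '%s\n' "$3" ;;  # this beta addresses by timestamp
    *)                     printf '%s\n' "$2" ;;  # default: address by version ID
  esac
}

# Hypothetical helper: build the request path from skill_id ($1) and version ($2).
# IDs are treated as opaque strings, so the only check is that both are non-empty.
skill_version_path() {
  if [ -z "$1" ] || [ -z "$2" ]; then
    echo "skill_id and version are both required" >&2
    return 1
  fi
  printf '/v1/skills/%s/versions/%s\n' "$1" "$2"
}

# Placeholder IDs; the timestamp is the example value from the parameter description.
skill_version_path "example_skill_id" \
  "$(pick_version "skills-2025-10-02" "example_version_id" "1759178010641129")"
# /v1/skills/example_skill_id/versions/1759178010641129
```

Because the format and length of IDs may change, the sketch decides from the beta header rather than from the shape of the ID.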

## Headers

- `"anthropic-version": optional string`

  The version of the Claude API you want to use.

  See [API versioning and version history](https://platform.claude.com/docs/en/api/versioning?sdk=http) for details.

- `"anthropic-beta": optional array of AnthropicBeta`

  Optional header to specify the beta version(s) you want to use.

  - `string`

  - `"computer-use-2024-10-22"`

  - `"computer-use-2025-01-24"`

  - `"output-128k-2025-02-19"`

  - `"mcp-client-2025-04-04"`

  - `"mcp-client-2025-11-20"`

  - `"dev-full-thinking-2025-05-14"`

  - `"interleaved-thinking-2025-05-14"`

  - `"code-execution-2025-05-22"`

  - `"context-1m-2025-08-07"`

  - `"context-management-2025-06-27"`

  - `"model-context-window-exceeded-2025-08-26"`

  - `"fast-mode-2026-02-01"`

  - `"output-300k-2026-03-24"`

  - `"user-profiles-2026-03-24"`

  - `"user-profiles-2026-08-18"`

  - `"user-profiles-2026-09-04"`

  - `"advisor-tool-2026-03-01"`

  - `"managed-agents-2026-04-01"`

  - `"dreaming-2026-04-21"`

  - `"thinking-token-count-2026-05-13"`

  - `"server-side-fallback-2026-06-01"`

  - `"server-side-fallback-2026-07-01"`

  - `"fallback-credit-2026-06-01"`

  - `"fallback-credit-2026-07-01"`

  - `"agent-memory-2026-07-22"`

  - `"mid-conversation-tool-changes-2026-07-01"`

  - `"compact-2026-01-12"`

  - `"computer-use-2025-11-24"`

  - `"mcp-tunnels-2026-06-22"`

  - `"structured-outputs-2025-11-13"`

  - `"task-budgets-2026-03-13"`

  - `"thinking-display-updates-2026-08-18"`

  - `"mid-conversation-output-config-2026-07-01"`

  - `"thinking-binding-controls-2026-08-01"`

  - `"mid-conversation-system-clear-at-2026-08-21"`

  - `"compact-2026-09-04"`

  - `"inline-tools-2026-09-15"`

  - `"mcp-client-2026-09-15"`

  - `"ce-plugins-2026-09-01"`

  - `"spend-limit-reads-2026-09-26"`

  - `"telemetry-destinations-2026-08-11"`

  - `"webhooks-2026-10-07"`

  - `"admin-user-sign-out-2026-10-08"`

  - `"message-threads-2026-08-12"`

  - `"analytics-usage-cost-2026-08-24"`

  - `"experimental-claude-tag-2026-10-21"`

  - `"admin-ip-allowlist-2026-10-22"`

  - `"ce-claude-code-managed-settings-2026-10-06"`

  - `"ce-connectors-2026-09-16"`

  - `"ce-project-tags-2026-10-09"`

  - `"efs-2026-10-01"`

  - `"google-managed-data-controls-2026-09-01"`

  - `"mcp-client-2026-11-21"`

  - `"platform-efs-attestation-2026-11-05"`

  - `"resumption-2026-10-08"`

  - `"thinking-display-titles-2026-12-01"`

  - `"user-profiles-billing-2026-10-01"`

- `"anthropic-workspace-id": optional string`

  Optional header to select the Workspace for this request. The value is a Workspace ID (for example, `wrkspc_011CZkZaBF1tNoB5wlCeusgy`).

  Only needed for credentials that can act on more than one Workspace. A credential that belongs to a specific Workspace may omit it; if sent, it must match that Workspace.
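The headers above can be assembled conditionally so that optional ones are sent only when they have a value. This is a minimal sketch: `build_headers` is a hypothetical helper, and joining several betas with commas in a single `anthropic-beta` header is an assumption about how the array is serialized.

```bash
# Hypothetical helper: print one "Name: value" header per line.
# $1 = Workspace ID (empty string to omit the header), remaining args = beta names
build_headers() {
  workspace_id=$1
  shift

  # Same version string as the curl examples on this page.
  printf 'anthropic-version: 2026-10-21\n'

  # Assumption: multiple betas are joined with commas in one header.
  # The subshell keeps the IFS change from leaking to the caller.
  if [ "$#" -gt 0 ]; then
    (IFS=,; printf 'anthropic-beta: %s\n' "$*")
  fi

  # Only sent when a Workspace ID was supplied.
  if [ -n "$workspace_id" ]; then
    printf 'anthropic-workspace-id: %s\n' "$workspace_id"
  fi
}

build_headers "wrkspc_011CZkZaBF1tNoB5wlCeusgy" "skills-2025-10-02"
# anthropic-version: 2026-10-21
# anthropic-beta: skills-2025-10-02
# anthropic-workspace-id: wrkspc_011CZkZaBF1tNoB5wlCeusgy
```

With curl 7.55.0 or later, the output can be piped into the request with `-H @-`, which reads headers from standard input.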

## Returns

- `BetaDeletedSkillVersion object`

  - `type: "skill_version_deleted"`

    Deleted object type.

    For Skill Versions, this is always `"skill_version_deleted"`.

    Default: `"skill_version_deleted"`

  - `skill_version_id: string`

    ID of the deleted Skill Version.

  - `id: string`

    **Deprecated**: Use `skill_version_id` instead; `id` always has the same value.

    Unique identifier for this Skill Version. The ID addresses the version in request paths and pins it in references.
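A client can confirm the deletion by checking `type` and then reading `skill_version_id` rather than the deprecated `id`. The sketch below uses hypothetical helpers (`json_string_field`, `deleted_version_id`) and a placeholder ID, and it assumes simple string values with no escaped quotes.

```bash
# Hypothetical helper: print the string value of key $2 from JSON text $1.
# Assumption: key and value are on the same line and contain no escaped quotes.
json_string_field() {
  printf '%s\n' "$1" |
    sed -n "s/.*\"$2\"[[:space:]]*:[[:space:]]*\"\([^\"]*\)\".*/\1/p" |
    head -n 1
}

# Hypothetical helper: print the deleted version's ID, or fail on any other object type.
deleted_version_id() {
  if [ "$(json_string_field "$1" type)" != "skill_version_deleted" ]; then
    echo "unexpected response type" >&2
    return 1
  fi
  json_string_field "$1" skill_version_id  # preferred over the deprecated id field
}

# Placeholder response body in the documented shape.
response='{"id": "example_version_id", "skill_version_id": "example_version_id", "type": "skill_version_deleted"}'
deleted_version_id "$response"
# example_version_id
```

The `sed` pattern keeps the sketch dependency-free; a real JSON parser is the safer choice in production code.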

## Errors

Any method can also return the general [HTTP errors](https://platform.claude.com/docs/en/api/errors?sdk=http).

Each code below is the value of `error.details.error_code` in the response body.

- `claude_code_key_creator_not_member` (HTTP status 400)

  The API key belongs to the Claude Code workspace, and the user who created it is no longer a member of the organization or of that workspace.

- `organization_on_hold` (HTTP status 400)

  Anthropic has disabled the organization for trust and safety reasons. This code is not returned when the organization is disabled for any other reason, such as billing. When present, `appeal_url` is the URL where the organization can appeal.
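Both codes share HTTP status 400, so a client has to branch on `error_code` to tell them apart. A minimal sketch follows. The helpers, messages, and sample body are hypothetical; the lookup matches the key by name wherever it appears.

```bash
# Hypothetical helper: print the string value of key $2 from JSON text $1.
# Assumption: key and value are on the same line and contain no escaped quotes.
json_string_field() {
  printf '%s\n' "$1" |
    sed -n "s/.*\"$2\"[[:space:]]*:[[:space:]]*\"\([^\"]*\)\".*/\1/p" |
    head -n 1
}

# Hypothetical helper: turn an error body into a one-line message.
explain_delete_error() {
  case "$(json_string_field "$1" error_code)" in
    claude_code_key_creator_not_member)
      echo "Key creator is no longer a member of the organization or workspace." ;;
    organization_on_hold)
      appeal_url=$(json_string_field "$1" appeal_url)  # optional field
      if [ -n "$appeal_url" ]; then
        echo "Organization on hold. Appeal at: $appeal_url"
      else
        echo "Organization on hold."
      fi ;;
    *)
      echo "No listed error_code; see the general HTTP errors." ;;
  esac
}

# Hypothetical body.
body='{"error": {"details": {"error_code": "organization_on_hold"}}}'
explain_delete_error "$body"
# Organization on hold.
```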

## Example

```bash
# Requires SKILL_ID, VERSION, and ANTHROPIC_API_KEY to be set.
curl "https://api.anthropic.com/v1/skills/$SKILL_ID/versions/$VERSION" \
    -X DELETE \
    -H 'anthropic-version: 2026-10-21' \
    -H "Authorization: Bearer $ANTHROPIC_API_KEY"
```

### Response (200)

```json
{
  "id": "id",
  "skill_version_id": "skill_version_id",
  "type": "skill_version_deleted"
}
```
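By default curl exits with status 0 even when the server returns an HTTP error, so a script needs to check the status code itself. The sketch below wraps the same request in a hypothetical `delete_skill_version` function and assumes that only HTTP 200 indicates success.

```bash
# Hypothetical wrapper. $1 = skill_id, $2 = version.
# Prints the response body on success; requires ANTHROPIC_API_KEY to be set.
delete_skill_version() {
  # -w appends the HTTP status code on its own final line of output.
  out=$(curl -sS "https://api.anthropic.com/v1/skills/$1/versions/$2" \
      -X DELETE \
      -H 'anthropic-version: 2026-10-21' \
      -H "Authorization: Bearer $ANTHROPIC_API_KEY" \
      -w '\n%{http_code}') || return 2  # curl itself failed (for example, a network error)

  http_status=$(printf '%s\n' "$out" | tail -n 1)  # last line: status code
  http_body=$(printf '%s\n' "$out" | sed '$d')     # everything before it: JSON body

  # Assumption: 200 is the only success status.
  if [ "$http_status" = "200" ]; then
    printf '%s\n' "$http_body"
  else
    printf 'HTTP %s: %s\n' "$http_status" "$http_body" >&2
    return 1
  fi
}

# Usage: delete_skill_version "$SKILL_ID" "$VERSION"
```

The distinct return codes let a caller separate an API error (1) from a failure to complete the request (2).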

## Example (Claude Platform on AWS)

```bash
# Signs the request with AWS Signature Version 4 (--aws-sigv4 requires curl 7.75.0 or later).
curl "https://aws-external-anthropic.$AWS_REGION.api.aws/v1/skills/$SKILL_ID/versions/$VERSION" \
    -X DELETE \
    -H 'anthropic-version: 2026-10-21' \
    --aws-sigv4 "aws:amz:$AWS_REGION:aws-external-anthropic" \
    --user "$AWS_ACCESS_KEY_ID:$AWS_SECRET_ACCESS_KEY" \
    -H "x-amz-security-token: $AWS_SESSION_TOKEN" \
    -H "anthropic-workspace-id: $ANTHROPIC_AWS_WORKSPACE_ID"
```

## Example (Google Cloud, Anthropic managed)

```bash
# Authenticates with an access token from Application Default Credentials.
curl "https://claude.googleapis.com/v1/projects/$ANTHROPIC_GOOGLE_CLOUD_PROJECT/locations/global/workspaces/$ANTHROPIC_GOOGLE_CLOUD_WORKSPACE_ID/invoke/v1/skills/$SKILL_ID/versions/$VERSION" \
    -X DELETE \
    -H 'anthropic-version: 2026-10-21' \
    -H "Authorization: Bearer $(gcloud auth application-default print-access-token)"
```

## Example (Microsoft Foundry)

```bash
# Authenticates with the Foundry API key in the api-key header.
curl "https://$ANTHROPIC_FOUNDRY_RESOURCE.services.ai.azure.com/anthropic/v1/skills/$SKILL_ID/versions/$VERSION" \
    -X DELETE \
    -H 'anthropic-version: 2026-10-21' \
    -H "api-key: $ANTHROPIC_FOUNDRY_API_KEY"
```
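All four examples end in the same `/v1/skills/{skill_id}/versions/{version}` path; the URLs differ only in the base that precedes it. A minimal sketch of selecting that base follows. The function name, the platform labels (`anthropic`, `aws`, `gcp`, `foundry`), and the sample values are hypothetical; the base URLs are copied from the examples above.

```bash
# Hypothetical helper. $1 = platform label (made up for this sketch),
# $2 = skill_id, $3 = version. Builds only the URL, not the authentication options.
skill_version_url() {
  case "$1" in
    anthropic) base="https://api.anthropic.com" ;;
    aws)       base="https://aws-external-anthropic.${AWS_REGION}.api.aws" ;;
    gcp)       base="https://claude.googleapis.com/v1/projects/${ANTHROPIC_GOOGLE_CLOUD_PROJECT}/locations/global/workspaces/${ANTHROPIC_GOOGLE_CLOUD_WORKSPACE_ID}/invoke" ;;
    foundry)   base="https://${ANTHROPIC_FOUNDRY_RESOURCE}.services.ai.azure.com/anthropic" ;;
    *)         echo "unknown platform: $1" >&2; return 1 ;;
  esac
  printf '%s/v1/skills/%s/versions/%s\n' "$base" "$2" "$3"
}

# Placeholder values for illustration only.
ANTHROPIC_FOUNDRY_RESOURCE="example-resource"
skill_version_url foundry "example_skill_id" "example_version_id"
# https://example-resource.services.ai.azure.com/anthropic/v1/skills/example_skill_id/versions/example_version_id
```

Authentication still differs per platform, so each request needs the options from its own example.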