---
title: Delete Spend Limit
url: https://platform.claude.com/docs/en/api/beta/organization/spend_limits/delete
---

# Delete Spend Limit

**DELETE** `/v1/organizations/spend_limits/{spend_limit_id}`

Delete a spend limit.

For a Claude Enterprise organization, this endpoint deletes a per-user
override, and the member falls back to any spend limit inherited for that
period. The organization's seat-tier, group, and organization-level limits
cannot be deleted through this endpoint. A Claude Console organization can
delete its organization and workspace limits, but not its `usage_tier` limit.
Deleting organization and workspace limits through the API is in an early
access preview.
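
These rules can be restated as a small client-side lookup. The sketch below is illustrative only: the function name `can_delete_spend_limit` and the labels it accepts (`enterprise`, `console`, `user_override`, `seat_tier`, and so on) are hypothetical shorthand for the categories described above, not values confirmed to be used by the API.

```bash
# Hypothetical helper: reports whether this endpoint can delete a given limit.
# Assumption: the organization and limit labels are illustrative shorthand,
# not API field values.
# Usage: can_delete_spend_limit <organization_type> <limit_kind>
can_delete_spend_limit() {
  case "$1:$2" in
    # Enterprise: only per-user overrides can be deleted.
    enterprise:user_override) echo "yes" ;;
    enterprise:seat_tier | enterprise:group | enterprise:organization) echo "no" ;;
    # Console: organization and workspace limits are deletable in preview.
    console:organization | console:workspace) echo "yes (early access preview)" ;;
    console:usage_tier) echo "no" ;;
    # Any combination this page does not cover.
    *) echo "unknown" ;;
  esac
}

can_delete_spend_limit enterprise user_override  # prints "yes"
can_delete_spend_limit console usage_tier        # prints "no"
```

Uncovered combinations print `unknown` rather than a guess, so the API response remains the final word.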

## Path parameters

- `spend_limit_id: string`

  ID of the spend limit to delete.

## Headers

- `"anthropic-version": optional string`

  The version of the Claude API you want to use.

  Read more about [versioning and our version history](https://platform.claude.com/docs/en/api/versioning?sdk=http).

## Returns

- `type: "spend_limit_deleted"`

  default: spend_limit_deleted

- `spend_limit_id: string`

  ID of the deleted spend limit.

- `id: string`

  **Deprecated**: Use `spend_limit_id` instead; `id` always has the same value.
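
One way to consume these fields is to check `type` first and then read `spend_limit_id`, ignoring the deprecated `id`. This is a minimal sketch: the helpers `json_string_field` and `deleted_spend_limit_id` and the value `example_id` are hypothetical, and the `sed` extraction assumes each key sits on the same line as its string value, with no escaped quotes. A dedicated JSON parser would be more robust.

```bash
# Hypothetical helper: prints the string value of key $1 in JSON text $2.
# Assumption: key and value share a line and contain no escaped quotes.
json_string_field() {
  printf '%s\n' "$2" |
    sed -n "s/.*\"$1\"[[:space:]]*:[[:space:]]*\"\([^\"]*\)\".*/\1/p"
}

# Hypothetical helper: prints the deleted ID, or returns 1 if the body
# is not a "spend_limit_deleted" response.
deleted_spend_limit_id() {
  [ "$(json_string_field type "$1")" = "spend_limit_deleted" ] || return 1
  json_string_field spend_limit_id "$1"
}

# "example_id" is a made-up placeholder value.
sample='{"id": "example_id", "spend_limit_id": "example_id", "type": "spend_limit_deleted"}'
deleted_spend_limit_id "$sample"  # prints "example_id"
```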

## Errors

Any method can also return the general [HTTP errors](https://platform.claude.com/docs/en/api/errors?sdk=http).

Each code below is the value of `error.details.error_code` in the response body.

- `sandbox_egress_restricted` (HTTP status 403)

  The request came from a Claude sandbox with restricted network access, and such sandboxes cannot call this endpoint. Send the request from outside the sandbox, or from a sandbox with unrestricted network access.

- `spend_limits_admin_api_writes_not_enabled` (HTTP status 403)

  The organization cannot retrieve, set, or delete spend limits with an Admin API credential.
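
Both codes share HTTP status 403, so a client has to read `error.details.error_code` to tell them apart. The following sketch shows one way to branch on it. The function name `explain_error` and its messages are hypothetical, the sample body is reduced to the one field described above (real responses may carry more), and the `sed` pattern assumes `error_code` appears once as a plain string.

```bash
# Hypothetical helper: maps an error response body ($1) to a short hint.
# Assumption: "error_code" appears once, on the same line as its value.
explain_error() {
  error_code=$(printf '%s\n' "$1" |
    sed -n 's/.*"error_code"[[:space:]]*:[[:space:]]*"\([^"]*\)".*/\1/p')

  case "$error_code" in
    sandbox_egress_restricted)
      echo "Resend from outside the sandbox or from an unrestricted sandbox." ;;
    spend_limits_admin_api_writes_not_enabled)
      echo "Admin API credentials cannot manage spend limits for this organization." ;;
    *)
      # No code, or a code not listed on this page.
      echo "See the general HTTP errors." ;;
  esac
}

# Reduced sample body containing only error.details.error_code.
explain_error '{"error": {"details": {"error_code": "sandbox_egress_restricted"}}}'
```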

## Example

```bash
# Requires SPEND_LIMIT_ID and ANTHROPIC_API_KEY to be set in the environment.
curl "https://api.anthropic.com/v1/organizations/spend_limits/$SPEND_LIMIT_ID" \
    -X DELETE \
    -H 'anthropic-version: 2026-10-21' \
    -H "Authorization: Bearer $ANTHROPIC_API_KEY"
```

### Response (200)

```json
{
  "id": "id",
  "spend_limit_id": "spend_limit_id",
  "type": "spend_limit_deleted"
}
```
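
By default, `curl` exits with status 0 even when the server returns an HTTP error such as 403, so a script needs to check the status code itself. A minimal sketch, assuming that 200 is the only success status and using a hypothetical wrapper named `delete_spend_limit` around the same request:

```bash
# Hypothetical wrapper: deletes spend limit $1 and prints the response body.
# Assumption: HTTP 200 is the only status treated as success.
delete_spend_limit() {
  # -w appends the HTTP status code on its own final line.
  response=$(curl -sS -w '\n%{http_code}' \
      "https://api.anthropic.com/v1/organizations/spend_limits/$1" \
      -X DELETE \
      -H 'anthropic-version: 2026-10-21' \
      -H "Authorization: Bearer $ANTHROPIC_API_KEY") || return 1

  # Split the output: the last line is the status, the rest is the body.
  http_status=$(printf '%s\n' "$response" | tail -n 1)
  body=$(printf '%s\n' "$response" | sed '$d')

  if [ "$http_status" = "200" ]; then
    printf '%s\n' "$body"
  else
    printf 'HTTP %s: %s\n' "$http_status" "$body" >&2
    return 1
  fi
}
```

Call it as `delete_spend_limit "$SPEND_LIMIT_ID"`. Failed HTTP requests write the error body to standard error and return a nonzero status, so the response stays available for inspection.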