---
title: Delete User Profile
url: https://platform.claude.com/docs/en/api/beta/user_profiles/delete
---

# Delete User Profile

**DELETE** `/v1/user_profiles/{user_profile_id}`

Delete a user profile, for example when the end customer closes their account.

Stop sending the profile's ID in your requests before you delete the profile. See the [User profiles guide](https://platform.claude.com/docs/en/manage-claude/user-profiles?sdk=http#delete-a-profile) for what happens after a profile is deleted.

## Path parameters

- `user_profile_id: string`

  The ID of the user profile to delete (`uprof_...`).
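
Because the ID is interpolated into the path, an empty or wrong variable sends the `DELETE` to an unintended URL. Here is a minimal sketch of a client-side guard, assuming the `uprof_` prefix is the only part of the format worth checking. The helper name `is_user_profile_id` is hypothetical and not part of the API.

```bash
# Hypothetical helper: succeeds only if the argument starts with "uprof_"
# and has at least one character after the prefix.
# Assumption: the prefix is the only documented part of the ID format.
is_user_profile_id() {
  case "${1:-}" in
    uprof_?*) return 0 ;;
    *) return 1 ;;
  esac
}
```

For example, `is_user_profile_id "$USER_PROFILE_ID" || exit 1` stops a script before it sends the request. Passing this check does not mean the profile exists.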

## Headers

- `"anthropic-version": optional string`

  The version of the Claude API you want to use.

  See [API versioning](https://platform.claude.com/docs/en/api/versioning?sdk=http) for details and the version history.

- `"anthropic-beta": optional array of AnthropicBeta`

  Optional header that specifies one or more beta versions to use.

  - `string`

  - `"computer-use-2024-10-22"`

  - `"computer-use-2025-01-24"`

  - `"output-128k-2025-02-19"`

  - `"mcp-client-2025-04-04"`

  - `"mcp-client-2025-11-20"`

  - `"dev-full-thinking-2025-05-14"`

  - `"interleaved-thinking-2025-05-14"`

  - `"code-execution-2025-05-22"`

  - `"context-1m-2025-08-07"`

  - `"context-management-2025-06-27"`

  - `"model-context-window-exceeded-2025-08-26"`

  - `"fast-mode-2026-02-01"`

  - `"output-300k-2026-03-24"`

  - `"user-profiles-2026-03-24"`

  - `"user-profiles-2026-08-18"`

  - `"user-profiles-2026-09-04"`

  - `"advisor-tool-2026-03-01"`

  - `"managed-agents-2026-04-01"`

  - `"dreaming-2026-04-21"`

  - `"thinking-token-count-2026-05-13"`

  - `"server-side-fallback-2026-06-01"`

  - `"server-side-fallback-2026-07-01"`

  - `"fallback-credit-2026-06-01"`

  - `"fallback-credit-2026-07-01"`

  - `"agent-memory-2026-07-22"`

  - `"mid-conversation-tool-changes-2026-07-01"`

  - `"compact-2026-01-12"`

  - `"computer-use-2025-11-24"`

  - `"mcp-tunnels-2026-06-22"`

  - `"structured-outputs-2025-11-13"`

  - `"task-budgets-2026-03-13"`

  - `"thinking-display-updates-2026-08-18"`

  - `"mid-conversation-output-config-2026-07-01"`

  - `"thinking-binding-controls-2026-08-01"`

  - `"mid-conversation-system-clear-at-2026-08-21"`

  - `"compact-2026-09-04"`

  - `"inline-tools-2026-09-15"`

  - `"mcp-client-2026-09-15"`

  - `"ce-plugins-2026-09-01"`

  - `"spend-limit-reads-2026-09-26"`

  - `"telemetry-destinations-2026-08-11"`

  - `"webhooks-2026-10-07"`

  - `"admin-user-sign-out-2026-10-08"`

  - `"message-threads-2026-08-12"`

  - `"analytics-usage-cost-2026-08-24"`

  - `"experimental-claude-tag-2026-10-21"`

  - `"admin-ip-allowlist-2026-10-22"`

  - `"ce-claude-code-managed-settings-2026-10-06"`

  - `"ce-connectors-2026-09-16"`

  - `"ce-project-tags-2026-10-09"`

  - `"efs-2026-10-01"`

  - `"google-managed-data-controls-2026-09-01"`

  - `"mcp-client-2026-11-21"`

  - `"platform-efs-attestation-2026-11-05"`

  - `"resumption-2026-10-08"`

  - `"thinking-display-titles-2026-12-01"`

  - `"user-profiles-billing-2026-10-01"`

- `"anthropic-workspace-id": optional string`

  Optional header to select the Workspace for this request. The value is a Workspace ID (for example, `wrkspc_011CZkZaBF1tNoB5wlCeusgy`).

  Needed only for credentials that can act on more than one Workspace. A credential that belongs to a specific Workspace may omit this header; if the header is sent, its value must match that Workspace.
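
The optional headers above can be added only when a value is available. The following is a minimal sketch that reuses the URL, version, and authorization header from this page's `api.anthropic.com` example. The function name `delete_user_profile` and the variables `ANTHROPIC_BETA` and `ANTHROPIC_WORKSPACE_ID` are hypothetical names chosen for illustration.

```bash
# Hypothetical wrapper: deletes the profile whose ID is passed as $1.
delete_user_profile() {
  local profile_id="$1"

  # Collect curl arguments in the function's positional parameters.
  set -- -X DELETE \
    -H 'anthropic-version: 2026-10-21' \
    -H "Authorization: Bearer $ANTHROPIC_API_KEY"

  # Hypothetical variable: send anthropic-beta only when it is non-empty.
  if [ -n "${ANTHROPIC_BETA:-}" ]; then
    set -- "$@" -H "anthropic-beta: $ANTHROPIC_BETA"
  fi

  # Hypothetical variable: needed only for multi-Workspace credentials.
  if [ -n "${ANTHROPIC_WORKSPACE_ID:-}" ]; then
    set -- "$@" -H "anthropic-workspace-id: $ANTHROPIC_WORKSPACE_ID"
  fi

  curl "https://api.anthropic.com/v1/user_profiles/$profile_id" "$@"
}
```

Call it as `delete_user_profile "$USER_PROFILE_ID"`. Building the arguments with `set --` keeps each header value intact as a single argument, even when it contains spaces.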

## Returns

- `BetaDeletedUserProfile object`

  - `type: "user_profile_deleted"`

    Object type. Always `user_profile_deleted`.

  - `user_profile_id: string`

    Identifier of the deleted user profile, prefixed `uprof_`.

  - `id: string`

    **Deprecated**: Use `user_profile_id` instead; `id` always has the same value.

    Identifier of the deleted user profile, prefixed `uprof_`.
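
A client can confirm the deletion by checking `type` and then reading `user_profile_id` rather than the deprecated `id`. This is a minimal sketch, assuming the response is a flat object with only the fields listed above and each key on the same line as its value. The helper name `deleted_profile_id` is hypothetical.

```bash
# Hypothetical helper: reads a response body on stdin and prints the
# deleted profile's ID. Returns 1 if the body is not a deletion object.
# Assumption: flat JSON, with each key on the same line as its value.
deleted_profile_id() {
  local body
  body=$(cat)

  # Reject anything whose type is not user_profile_deleted.
  printf '%s\n' "$body" |
    grep '"type"[[:space:]]*:[[:space:]]*"user_profile_deleted"' >/dev/null ||
    return 1

  # Extract user_profile_id and ignore the deprecated id field.
  printf '%s\n' "$body" |
    sed -n 's/.*"user_profile_id"[[:space:]]*:[[:space:]]*"\(uprof_[^"]*\)".*/\1/p'
}
```

Pipe the `curl` output into `deleted_profile_id` to use it. Pattern matching keeps the sketch free of extra dependencies; a real JSON parser such as `jq` is the sturdier choice for production scripts.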

## Example

```bash
# Requires USER_PROFILE_ID (uprof_...) and ANTHROPIC_API_KEY to be set.
curl "https://api.anthropic.com/v1/user_profiles/$USER_PROFILE_ID" \
    -X DELETE \
    -H 'anthropic-version: 2026-10-21' \
    -H "Authorization: Bearer $ANTHROPIC_API_KEY"
```

### Response (200)

```json
{
  "id": "uprof_011CZkZCu8hGbp5mYRQgUmz9",
  "type": "user_profile_deleted",
  "user_profile_id": "uprof_011CZkZCu8hGbp5mYRQgUmz9"
}
```

## Example (Claude Platform on AWS)

```bash
# Signs the request with AWS SigV4; --aws-sigv4 requires curl 7.75.0 or later.
curl "https://aws-external-anthropic.$AWS_REGION.api.aws/v1/user_profiles/$USER_PROFILE_ID" \
    -X DELETE \
    -H 'anthropic-version: 2026-10-21' \
    --aws-sigv4 "aws:amz:$AWS_REGION:aws-external-anthropic" \
    --user "$AWS_ACCESS_KEY_ID:$AWS_SECRET_ACCESS_KEY" \
    -H "x-amz-security-token: $AWS_SESSION_TOKEN" \
    -H "anthropic-workspace-id: $ANTHROPIC_AWS_WORKSPACE_ID"
```

## Example (Google Cloud, Anthropic managed)

```bash
# Authenticates with an access token from Application Default Credentials.
curl "https://claude.googleapis.com/v1/projects/$ANTHROPIC_GOOGLE_CLOUD_PROJECT/locations/global/claudeOrganization/invoke/v1/user_profiles/$USER_PROFILE_ID" \
    -X DELETE \
    -H 'anthropic-version: 2026-10-21' \
    -H "Authorization: Bearer $(gcloud auth application-default print-access-token)"
```