---
title: Delete Workspace Member
url: https://platform.claude.com/docs/en/api/beta/organization/workspaces/members/remove
---

# Delete Workspace Member

**DELETE** `/v1/organizations/workspaces/{workspace_id}/members/{user_id}`

Removes a User from a Workspace.

## Path parameters

- `workspace_id: string`

  ID of the Workspace to remove the member from.

- `user_id: string`

  ID of the User to remove from the Workspace.
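
Both IDs are substituted directly into the request path. The following is a minimal sketch of that step. The `member_url` helper is hypothetical, and it assumes the IDs contain no characters that need URL encoding.

```bash
# member_url is a hypothetical helper, not part of the API.
# Assumption: the IDs need no URL encoding.
# Usage: member_url WORKSPACE_ID USER_ID
member_url() {
  # Refuse to build a path with an empty segment.
  if [ -z "${1:-}" ] || [ -z "${2:-}" ]; then
    echo "workspace_id and user_id are both required" >&2
    return 1
  fi
  printf 'https://api.anthropic.com/v1/organizations/workspaces/%s/members/%s\n' "$1" "$2"
}

member_url "wrkspc_01AbCdEfGhJkLmNpQrStUvWx" "user_01WxYzAbCdEfGhJkMnPqRsTu"
```

The check for empty values keeps an unset shell variable from producing a `DELETE` request against a malformed path.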

## Headers

- `"anthropic-version": optional string`

  The version of the Claude API you want to use.

  For details and the version history, see [API versioning](https://platform.claude.com/docs/en/api/versioning?sdk=http).
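
Because `anthropic-version` is optional, a script can send it only when a version is pinned. This is a minimal sketch: the `request_headers` helper is hypothetical, and the `Authorization` header follows the curl example on this page.

```bash
# request_headers is a hypothetical helper, not part of the API.
# Usage: request_headers API_KEY [VERSION]
# Prints one header per line.
request_headers() {
  printf 'Authorization: Bearer %s\n' "$1"
  # Emit the optional version header only when a version was supplied.
  if [ -n "${2:-}" ]; then
    printf 'anthropic-version: %s\n' "$2"
  fi
}

# "placeholder-key" is a stand-in value, not a real key.
request_headers "placeholder-key" "2026-10-21"
```

curl 7.55.0 and later can read headers from a file, so in Bash the output can be passed as `-H @<(request_headers "$ANTHROPIC_API_KEY" 2026-10-21)`. This also keeps the key out of curl's argument list.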

## Returns

- `type: "workspace_member_deleted"`

  Deleted object type.

  For Workspace Members, this is always `"workspace_member_deleted"`.

  Default: `"workspace_member_deleted"`

- `user_id: string`

  ID of the User that was removed.

- `workspace_id: string`

  ID of the Workspace the User was removed from.
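
A caller can compare these three fields against its request to confirm that the intended member was removed. This is a minimal sketch with two hypothetical helpers, `json_field` and `confirms_deletion`. It assumes each key appears once, on the same line as its value, and that values contain no escaped quotes.

```bash
# json_field is a hypothetical helper: prints the string value of a key.
# Assumption: flat JSON, key and value on one line, no escaped quotes.
json_field() {
  printf '%s\n' "$1" |
    sed -n "s/.*\"$2\"[[:space:]]*:[[:space:]]*\"\([^\"]*\)\".*/\1/p" |
    head -n 1
}

# confirms_deletion is a hypothetical helper.
# Usage: confirms_deletion BODY WORKSPACE_ID USER_ID
# Succeeds only when the type and both IDs match.
confirms_deletion() {
  [ "$(json_field "$1" type)" = "workspace_member_deleted" ] &&
    [ "$(json_field "$1" workspace_id)" = "$2" ] &&
    [ "$(json_field "$1" user_id)" = "$3" ]
}

body='{
  "type": "workspace_member_deleted",
  "user_id": "user_01WxYzAbCdEfGhJkMnPqRsTu",
  "workspace_id": "wrkspc_01AbCdEfGhJkLmNpQrStUvWx"
}'

if confirms_deletion "$body" "wrkspc_01AbCdEfGhJkLmNpQrStUvWx" "user_01WxYzAbCdEfGhJkMnPqRsTu"; then
  echo "member removed"
fi
```

The `sed` extraction avoids extra dependencies; a JSON parser such as `jq` is more robust where it is available.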

## Errors

Each code below is the value of `error.details.error_code` in the response body.

Like any method, this one can also return the general [HTTP errors](https://platform.claude.com/docs/en/api/errors?sdk=http).

- `sandbox_egress_restricted` (HTTP status 403)

  The request came from a Claude sandbox with restricted network access, and such sandboxes are not allowed to make this request. Send it from outside the sandbox, or from a sandbox with unrestricted network access.
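
Matching on both the HTTP status and `error_code` separates this case from other 403 responses. This is a minimal sketch: `describe_result` and its messages are hypothetical, and the sample body is trimmed to the `error.details.error_code` path rather than being a full error response.

```bash
# describe_result is a hypothetical helper, not part of the API.
# Usage: describe_result HTTP_STATUS BODY
describe_result() {
  # Assumption: "error_code" appears at most once in the body.
  # The variable is empty when the body has no error_code.
  code=$(printf '%s\n' "$2" |
    sed -n 's/.*"error_code"[[:space:]]*:[[:space:]]*"\([^"]*\)".*/\1/p' |
    head -n 1)

  case "$1:$code" in
    200:*) echo "deleted" ;;
    403:sandbox_egress_restricted) echo "blocked: resend from outside the restricted sandbox" ;;
    *) echo "failed: HTTP $1" ;;
  esac
}

# Illustrative body, trimmed to the documented error_code path.
describe_result 403 '{"error":{"details":{"error_code":"sandbox_egress_restricted"}}}'
```

To obtain both inputs from curl, add `-o body.json -w '%{http_code}'`, which writes the body to a file (the name `body.json` is arbitrary) and prints the status code.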

## Example

```bash
# Set WORKSPACE_ID, USER_ID, and ANTHROPIC_API_KEY before running.
curl "https://api.anthropic.com/v1/organizations/workspaces/$WORKSPACE_ID/members/$USER_ID" \
    -X DELETE \
    -H 'anthropic-version: 2026-10-21' \
    -H "Authorization: Bearer $ANTHROPIC_API_KEY"
```

### Response (200)

```json
{
  "type": "workspace_member_deleted",
  "user_id": "user_01WxYzAbCdEfGhJkMnPqRsTu",
  "workspace_id": "wrkspc_01AbCdEfGhJkLmNpQrStUvWx"
}
```