---
title: Deny Connector Request
url: https://platform.claude.com/docs/en/api/beta/organization/connector_requests/deny
---

# Deny Connector Request

**POST** `/v1/organizations/connector_requests/{directory_connector_id}/deny`

Deny the organization's Connector Request for one directory connector. Every member
waiting on it is denied. With `block` set to `true`, the connector is also blocked, so
members can no longer ask for it.

The denial records the calling Admin API key as `resolved_by`, along with one new
`resolution_id`. Members are not emailed; claude.ai shows them the outcome. While the
Connector Request is `denied`, the call is accepted as a retry, and it sets the block if
`block` is `true` and no block is set yet. While the Connector Request is `approved`, the
call returns a `400` with error code `connector_request_approved`; set a Connector Request
Block instead if members should not be able to ask for the connector again.
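
The effect of the call depends on the Connector Request's current `status`. The sketch below models those rules locally, without calling the API. The `deny_outcome` helper and its output strings are hypothetical, and it assumes an existing block is simply left in place.

```bash
# Hypothetical helper: describes what a deny call is expected to do.
# Usage: deny_outcome STATUS BLOCK_REQUESTED ALREADY_BLOCKED
deny_outcome() {
  local state="$1" block="$2" blocked="$3" action
  case "$state" in
    approved) echo "400 connector_request_approved"; return 0 ;;
    pending)  action="deny waiting members" ;;
    denied)   action="accept as retry" ;;
    *)        echo "unknown status: $state" >&2; return 1 ;;
  esac
  # Assumption: the block is only set when requested and not already present.
  if [ "$block" = true ] && [ "$blocked" != true ]; then
    action="$action, set block"
  fi
  echo "$action"
}
```

For example, `deny_outcome denied true false` prints `accept as retry, set block`.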

A denial runs in steps, and each step takes effect on its own. A `503` means the call may
have stopped partway: members it already denied stay denied, and repeating the call
finishes the rest. A `503` with error code `block_not_recorded` means that the members were
denied but the block was not recorded; repeat the call to record it.
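
Because a repeated call finishes a partial denial, a client can retry on `503`. Here is a minimal sketch: the `deny_with_retry` helper, the five-attempt limit, and the exponential backoff are assumptions for illustration, not requirements stated by the API.

```bash
# Hypothetical helper: repeats the deny call while it returns 503.
# Usage: deny_with_retry DIRECTORY_CONNECTOR_ID JSON_BODY [MAX_ATTEMPTS]
deny_with_retry() {
  local id="$1" body="$2" max="${3:-5}" attempt=1 code  # assumed default: 5 attempts
  while :; do
    # Discard the response body and keep only the HTTP status code.
    code=$(curl -sS -o /dev/null -w '%{http_code}' \
      "https://api.anthropic.com/v1/organizations/connector_requests/$id/deny" \
      -X POST \
      -H 'anthropic-version: 2026-10-21' \
      -H 'anthropic-beta: ce-connectors-2026-09-16' \
      -H "Authorization: Bearer $ANTHROPIC_API_KEY" \
      -H 'content-type: application/json' \
      -d "$body")
    # Stop on any status other than 503, or once the attempts are used up.
    if [ "$code" != 503 ] || [ "$attempt" -ge "$max" ]; then
      echo "$code"
      return 0
    fi
    sleep $((1 << (attempt - 1)))  # assumed backoff: 1, 2, 4, ... seconds
    attempt=$((attempt + 1))
  done
}
```

Each retry resends the same body, so a requested `block` is still set if an earlier attempt ended with `block_not_recorded`.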

**Accepted credentials:** an Admin API key with the `write:connector_requests` scope.

Every request must include the beta header `anthropic-beta: ce-connectors-2026-09-16`. A request without it returns `404`, exactly as if the endpoint did not exist. The Connectors API is in beta and is available to Claude Enterprise organizations only. It is not available to Claude Platform (Claude Console) organizations, or to organizations with HIPAA readiness enabled.
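
A missing beta header looks the same as a wrong URL, so it can help to attach the headers in one place. The `connectors_api` wrapper below is a hypothetical sketch that reuses the header values from this page and assumes `ANTHROPIC_API_KEY` holds an Admin API key with the `write:connector_requests` scope.

```bash
# Hypothetical wrapper: always sends the version, beta, and auth headers.
# Usage: connectors_api METHOD PATH [extra curl arguments]
# Assumption: ANTHROPIC_API_KEY is an Admin API key with the required scope.
connectors_api() {
  local method="$1" endpoint="$2"
  shift 2  # anything left is passed straight to curl
  curl -sS -X "$method" "https://api.anthropic.com$endpoint" \
    -H 'anthropic-version: 2026-10-21' \
    -H 'anthropic-beta: ce-connectors-2026-09-16' \
    -H "Authorization: Bearer $ANTHROPIC_API_KEY" \
    "$@"
}
```

A denial then becomes `connectors_api POST "/v1/organizations/connector_requests/$DIRECTORY_CONNECTOR_ID/deny"`.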

## Path parameters

- `directory_connector_id: string`

  ID of the connector's listing in the connector directory (prefixed `mcpd_`), the same ID as `directory_connector.id` on Connector Requests and Connector Request Blocks.
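
The path takes the directory listing's `mcpd_` ID, not the organization's `mcpsrv_` Connector ID. A client could check the prefix before building the path, as in this sketch; the `deny_path` helper is hypothetical and only inspects the prefix, so it does not confirm that the listing exists.

```bash
# Hypothetical helper: prints the deny path for a directory listing ID.
# It checks only the prefix, not whether the listing exists.
deny_path() {
  case "$1" in
    mcpd_?*)
      echo "/v1/organizations/connector_requests/$1/deny" ;;
    mcpsrv_*)
      echo "got a Connector ID; pass directory_connector.id instead" >&2
      return 1 ;;
    *)
      echo "expected an ID prefixed mcpd_" >&2
      return 1 ;;
  esac
}
```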

## Headers

- `"anthropic-beta": array of AnthropicBeta`

  This endpoint is in beta: requests must send `ce-connectors-2026-09-16` in this header.

  - `string`

  - `"computer-use-2024-10-22"`

  - `"computer-use-2025-01-24"`

  - `"output-128k-2025-02-19"`

  - `"mcp-client-2025-04-04"`

  - `"mcp-client-2025-11-20"`

  - `"dev-full-thinking-2025-05-14"`

  - `"interleaved-thinking-2025-05-14"`

  - `"code-execution-2025-05-22"`

  - `"context-1m-2025-08-07"`

  - `"context-management-2025-06-27"`

  - `"model-context-window-exceeded-2025-08-26"`

  - `"fast-mode-2026-02-01"`

  - `"output-300k-2026-03-24"`

  - `"user-profiles-2026-03-24"`

  - `"user-profiles-2026-08-18"`

  - `"user-profiles-2026-09-04"`

  - `"advisor-tool-2026-03-01"`

  - `"managed-agents-2026-04-01"`

  - `"dreaming-2026-04-21"`

  - `"thinking-token-count-2026-05-13"`

  - `"server-side-fallback-2026-06-01"`

  - `"server-side-fallback-2026-07-01"`

  - `"fallback-credit-2026-06-01"`

  - `"fallback-credit-2026-07-01"`

  - `"agent-memory-2026-07-22"`

  - `"mid-conversation-tool-changes-2026-07-01"`

  - `"compact-2026-01-12"`

  - `"computer-use-2025-11-24"`

  - `"mcp-tunnels-2026-06-22"`

  - `"structured-outputs-2025-11-13"`

  - `"task-budgets-2026-03-13"`

  - `"thinking-display-updates-2026-08-18"`

  - `"mid-conversation-output-config-2026-07-01"`

  - `"thinking-binding-controls-2026-08-01"`

  - `"mid-conversation-system-clear-at-2026-08-21"`

  - `"compact-2026-09-04"`

  - `"inline-tools-2026-09-15"`

  - `"mcp-client-2026-09-15"`

  - `"ce-plugins-2026-09-01"`

  - `"spend-limit-reads-2026-09-26"`

  - `"telemetry-destinations-2026-08-11"`

  - `"webhooks-2026-10-07"`

  - `"admin-user-sign-out-2026-10-08"`

  - `"message-threads-2026-08-12"`

  - `"analytics-usage-cost-2026-08-24"`

  - `"experimental-claude-tag-2026-10-21"`

  - `"admin-ip-allowlist-2026-10-22"`

  - `"ce-claude-code-managed-settings-2026-10-06"`

  - `"ce-connectors-2026-09-16"`

  - `"ce-project-tags-2026-10-09"`

  - `"efs-2026-10-01"`

  - `"google-managed-data-controls-2026-09-01"`

  - `"mcp-client-2026-11-21"`

  - `"platform-efs-attestation-2026-11-05"`

  - `"resumption-2026-10-08"`

  - `"thinking-display-titles-2026-12-01"`

  - `"user-profiles-billing-2026-10-01"`

## Body parameters

- `block: optional boolean`

  Also set a Connector Request Block on the connector, so that members can no longer ask for it. Defaults to `false`.
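
To deny and block in one call, send `block` in a JSON body. This is a minimal sketch; the `deny_connector` helper is hypothetical, and the `content-type: application/json` header is an assumption about how the body is sent.

```bash
# Hypothetical helper: denies a Connector Request, optionally blocking it.
# Usage: deny_connector DIRECTORY_CONNECTOR_ID [true|false]
deny_connector() {
  local id="$1" block="${2:-false}"  # mirrors the documented default of false
  # Assumption: the body is sent as JSON with a content-type header.
  curl -sS "https://api.anthropic.com/v1/organizations/connector_requests/$id/deny" \
    -X POST \
    -H 'anthropic-version: 2026-10-21' \
    -H 'anthropic-beta: ce-connectors-2026-09-16' \
    -H "Authorization: Bearer $ANTHROPIC_API_KEY" \
    -H 'content-type: application/json' \
    -d "{\"block\": $block}"
}
```

For example, `deny_connector "$DIRECTORY_CONNECTOR_ID" true` sends the body `{"block": true}`.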

## Returns

- `BetaConnectorRequest object`

  The requests the organization's current members made for one directory connector,
  gathered into one object. It has no ID of its own and is addressed by
  `directory_connector.id`.

  - `type: "connector_request"`

    Object type. Always `connector_request`.

    default: connector_request

  - `blocked: boolean`

    Whether a Connector Request Block is set on the connector, so that members cannot ask for it.

  - `connector_id: string or null`

    ID of the organization's Connector for this listing (prefixed `mcpsrv_`), however it was added; null while the organization has none, including after it removed one.

  - `created_at: string`

    RFC 3339 datetime string: when the first of the current requesters asked.

    format: date-time

  - `directory_connector: BetaDirectoryConnector`

    The directory connector the members asked for.

    - `type: "directory_connector"`

      Object type. Always `directory_connector`.

      default: directory_connector

    - `id: string`

      Tagged ID of the directory listing (`mcpd_` prefix). The same for every organization; distinct from the `mcpsrv_` ID an organization's enabled connector has.

    - `description: string or null`

      The listing's one-line description; null when the listing gives none, or once delisted.

    - `directory_url: string or null`

      The listing's page in the connector directory on claude.ai; null when the listing has no page yet, or once delisted.

    - `name: string or null`

      The listing's display name as members see it. Once delisted, the last name the directory gave the connector, or null.

    - `url: string or null`

      The origin (`scheme://host[:port]`) of the server's URL, never its path or query; null when the listing has no fixed URL (none, or one chosen at enable time), or once delisted.

  - `latest_requested_at: string`

    RFC 3339 datetime string: when a member most recently asked.

    format: date-time

  - `resolution_id: string or null`

    Identifies the decision that `status` reports (prefixed `rsln_`), and is the same for every requester that decision answered; null while `pending`, or when that decision was made before decisions had identifiers.

  - `resolved_at: string or null`

    RFC 3339 datetime string: when the decision that `status` reports was made; null while `pending`.

    format: date-time

  - `resolved_by: BetaConnectorRequestResolvedBy or null`

    Who made the decision that `status` reports: an `api_actor` for an Admin API key (named even after the key is deleted) or a `user_actor` for an owner in claude.ai. It is null while `pending`, when the deciding owner has left the organization or deleted their account, or when Anthropic enabled the connector.

    - `BetaConnectorUserActor object`

      A member of the organization, by identity only: their user ID, name and
      email address.

      - `type: "user_actor"`

        Actor type. Always `user_actor`.

        default: user_actor

      - `email_address: string or null`

        The member's email address; null if the account was deleted.

      - `name: string or null`

        The member's full name; null if not set or the account was deleted.

      - `user_id: string`

        Tagged ID of the user (`user_` prefix).

    - `BetaConnectorAPIActor object`

      The Admin API key that acted, identified by its ID.

      - `type: "api_actor"`

        Actor type. Always `api_actor`.

        default: api_actor

      - `api_key_id: string`

        Tagged ID of the API key (`apikey_` prefix).

  - `status: BetaConnectorRequestStatus`

    `pending` while any member is waiting for a decision; otherwise the most recent decision, `approved` or `denied`, whether made through this API or in claude.ai. It reports the requests, not whether the connector is enabled now.

    - `"approved"`

    - `"denied"`

    - `"pending"`
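
After a call, `status`, `blocked`, and the type of `resolved_by` are usually enough to confirm what happened. The hypothetical `summarize_request` helper below pulls them out with `grep` to stay dependency-free. It assumes each key and its value sit on the same line, so a real JSON parser is the safer choice in production.

```bash
# Hypothetical helper: prints a one-line summary of a Connector Request object.
# Assumption: each key and its value appear on the same line of the JSON.
summarize_request() {
  local json="$1" state blocked actor
  state=$(printf '%s' "$json" | grep -oE '"status": *"[a-z]+"' | cut -d'"' -f4)
  blocked=$(printf '%s' "$json" | grep -oE '"blocked": *(true|false)' | grep -oE 'true|false')
  # Only resolved_by has a type ending in _actor; no match means it is null.
  actor=$(printf '%s' "$json" | grep -oE '"type": *"[a-z]+_actor"' | cut -d'"' -f4 || true)
  echo "status=$state blocked=$blocked resolved_by=${actor:-null}"
}
```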

## Errors

Any method can also return the general [HTTP errors](https://platform.claude.com/docs/en/api/errors?sdk=http).

Each code below is the value of `error.details.error_code` in the response body.

- `connector_request_approved` (HTTP status 400)

  The Connector Request is already approved and no member is waiting on it, so it cannot be denied. Set a Connector Request Block if members should not be able to ask for the connector again.

- `too_many_connector_requests` (HTTP status 400)

  There are more connector requests than this endpoint can read in one call, and retrying will not help. The message says which filter, if any, narrows the call.

- `sandbox_egress_restricted` (HTTP status 403)

  The request came from a Claude sandbox with restricted network access, which is not allowed to make this request. Send it from outside the sandbox, or from a sandbox with unrestricted network access.

- `block_not_recorded` (HTTP status 503)

  The members waiting on the connector were denied, but the Connector Request Block could not be recorded. Repeat the request to finish.
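
The codes above differ mainly in whether repeating the call can help. One way to branch on them is sketched below; the `next_step` helper and its messages are hypothetical, and it assumes `error_code` appears once in the body, on the same line as its value.

```bash
# Hypothetical helper: suggests a next step from the HTTP status and error body.
# Usage: next_step HTTP_STATUS RESPONSE_BODY
# Assumption: error_code appears once, on the same line as its value.
next_step() {
  local http="$1" body="$2" code
  code=$(printf '%s' "$body" | grep -oE '"error_code": *"[a-z_]+"' | cut -d'"' -f4 || true)
  case "$http:$code" in
    400:connector_request_approved)  echo "stop: set a Connector Request Block instead" ;;
    400:too_many_connector_requests) echo "stop: retrying will not help" ;;
    403:sandbox_egress_restricted)   echo "resend from an unrestricted network" ;;
    503:*)                           echo "retry" ;;  # includes block_not_recorded
    *)                               echo "see the general HTTP errors" ;;
  esac
}
```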

## Example

```bash
curl "https://api.anthropic.com/v1/organizations/connector_requests/$DIRECTORY_CONNECTOR_ID/deny" \
    -X POST \
    -H 'anthropic-version: 2026-10-21' \
    -H 'anthropic-beta: ce-connectors-2026-09-16' \
    -H "Authorization: Bearer $ANTHROPIC_API_KEY"
```

### Response (200)

```json
{
  "blocked": true,
  "connector_id": "connector_id",
  "created_at": "2019-12-27T18:11:19.117Z",
  "directory_connector": {
    "id": "id",
    "description": "description",
    "directory_url": "directory_url",
    "name": "name",
    "type": "directory_connector",
    "url": "url"
  },
  "latest_requested_at": "2019-12-27T18:11:19.117Z",
  "resolution_id": "resolution_id",
  "resolved_at": "2019-12-27T18:11:19.117Z",
  "resolved_by": {
    "email_address": "email_address",
    "name": "name",
    "type": "user_actor",
    "user_id": "user_id"
  },
  "status": "approved",
  "type": "connector_request"
}
```