---
title: Deny Spend Limit Increase Request
url: https://platform.claude.com/docs/en/api/beta/organization/spend_limits/increase_requests/deny
---

# Deny Spend Limit Increase Request

**POST** `/v1/organizations/spend_limit_increase_requests/{spend_limit_increase_request_id}/deny`

Deny a pending spend limit increase request.

The call is idempotent for a request that is already `denied`. Denying a request
that is already `approved` returns HTTP 400. Anthropic emails the requester
unless `suppress_notification` is set.
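
A minimal sketch of how a caller might act on these outcomes. The helper name `deny_request` and its return codes are hypothetical. The sketch assumes that repeating the call on an already-`denied` request returns 200, and that `ANTHROPIC_API_KEY` is set.

```bash
# Hypothetical helper: deny one request and branch on the HTTP status.
# Assumes ANTHROPIC_API_KEY is set in the environment.
deny_request() {
  request_id="$1"
  # -o /dev/null discards the response body; -w prints only the status code.
  http_status=$(curl -s -o /dev/null -w '%{http_code}' \
    "https://api.anthropic.com/v1/organizations/spend_limit_increase_requests/${request_id}/deny" \
    -H 'Content-Type: application/json' \
    -H 'anthropic-version: 2026-10-21' \
    -H "Authorization: Bearer $ANTHROPIC_API_KEY" \
    -d '{}')
  case "$http_status" in
    # Assumption: a repeat call on an already-denied request also returns 200.
    200) echo "denied: $request_id" ;;
    # One documented cause of 400 is a request that was already approved.
    400) echo "not denied (possibly already approved): $request_id" >&2; return 1 ;;
    *)   echo "unexpected HTTP status $http_status: $request_id" >&2; return 2 ;;
  esac
}
```

Because the call is idempotent on `denied`, retrying after a timeout should be safe. A 400 caused by an approved request will not clear on retry.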

## Path parameters

- `spend_limit_increase_request_id: string`

  ID of the spend limit increase request.

## Headers

- `"anthropic-version": optional string`

  The version of the Claude API you want to use.

  Read more about [versioning and our version history](https://platform.claude.com/docs/en/api/versioning?sdk=http).

## Body parameters

- `suppress_notification: optional boolean`

  When set, Anthropic does not email the requester about the denial.
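
A minimal sketch of denying a request without emailing the requester. The helper name `deny_silently` is hypothetical, and the sketch assumes that "set" means sending `true` and that `ANTHROPIC_API_KEY` is available.

```bash
# Hypothetical helper: deny a request and suppress the notification email.
# Assumes ANTHROPIC_API_KEY is set and that `true` turns the email off.
deny_silently() {
  curl -s \
    "https://api.anthropic.com/v1/organizations/spend_limit_increase_requests/$1/deny" \
    -H 'Content-Type: application/json' \
    -H 'anthropic-version: 2026-10-21' \
    -H "Authorization: Bearer $ANTHROPIC_API_KEY" \
    -d '{"suppress_notification": true}'
}
```

Call it as `deny_silently "$SPEND_LIMIT_INCREASE_REQUEST_ID"`. Sending `{}` as the body instead leaves the email notification on.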

## Returns

- `BetaSpendLimitIncreaseRequest object`

  - `type: "spend_limit_increase_request"`

    default: spend_limit_increase_request

  - `id: string`

  - `actor: BetaSpendLimitIncreaseRequestActor`

    Who submitted the increase request.

    - `BetaSpendLimitUserActor object`

      A user within the organization. `name` and `email_address` are
      null when the underlying account is unavailable or has been deleted;
      `deleted` is true only for deleted accounts.

      - `type: "user_actor"`

        Actor type. Always `user_actor`.

        default: user_actor

      - `deleted: boolean`

        True only when the underlying account has been deleted.

        default: false

      - `email_address: string or null`

        The user's email address. Null when the account is unavailable or has been deleted.

      - `name: string or null`

        The user's current display name. Null when the account is unavailable, has been deleted, or has no name set.

      - `user_id: string`

        Tagged ID of the user.

    - `BetaSpendLimitScopedAPIKeyActor object`

      A scoped Admin API key acting on behalf of the organization.

      - `type: "scoped_api_key_actor"`

        default: scoped_api_key_actor

      - `scoped_api_key_id: string`

  - `created_at: string`

    format: date-time

  - `period: BetaSpendLimitPeriod`

    - `"daily"`

    - `"monthly"`

    - `"weekly"`

  - `resolution: BetaSpendLimitIncreaseRequestResolution or null`

    How the request was resolved, or `null` while it is pending.

    - `BetaSpendLimitIncreaseRequestDecisionResolution object`

      The request was resolved in some way other than automatic approval: an
      approve or deny call to this API, an admin's action in claude.ai, or an
      action by Anthropic.

      - `type: "decision"`

        Always `decision` for this variant.

        default: decision

    - `BetaSpendLimitIncreaseRequestAutoApprovalResolution object`

      The request was approved automatically under the organization's
      auto-approval setting. The member's per-user limit for the request's
      `period` was raised by a fixed amount for the rest of that period. While
      the raise is in place, that limit's `auto_raise` field says when it
      expires.

      - `type: "auto_approval"`

        Always `auto_approval` for this variant.

        default: auto_approval

      - `amount: string`

        The per-user limit the approval set, as a non-negative integer decimal string in the minor unit of `currency`.

      - `currency: string`

        ISO 4217 code of the currency of `amount` and `increase_amount`.

      - `increase_amount: string`

        The amount the approval added to the limit that had stopped the member, as a non-negative integer decimal string in the minor unit of `currency`.

  - `resolved_at: string or null`

    format: date-time

  - `resolved_by: BetaSpendLimitIncreaseRequestResolvedBy or null`

    Who approved or denied the increase request.

    - `BetaSpendLimitUserActor object`

      A user within the organization. `name` and `email_address` are
      null when the underlying account is unavailable or has been deleted;
      `deleted` is true only for deleted accounts.

    - `BetaSpendLimitScopedAPIKeyActor object`

      A scoped Admin API key acting on behalf of the organization.

  - `spend_summary: BetaSpendSummary or null`

    Per-member effective-limit report row (`GET /spend_limits/effective`).

    - `actor: BetaSpendLimitUserActor or BetaSpendLimitScopedAPIKeyActor`

      - `BetaSpendLimitUserActor object`

        A user within the organization. `name` and `email_address` are
        null when the underlying account is unavailable or has been deleted;
        `deleted` is true only for deleted accounts.

      - `BetaSpendLimitScopedAPIKeyActor object`

        A scoped Admin API key acting on behalf of the organization.

    - `amount: string or null`

      Effective limit amount as a non-negative integer decimal string in the minor unit of `currency` (cents for USD). `null` means no limit applies for this row's `period`. Each period resolves independently, so another period may still cap this member.

    - `auto_raise: BetaSpendLimitAutoRaise or null`

      The `auto_raise` of the limit that `spend_limit_id` identifies: `null` unless `source` is the member's own per-user limit (type `user`) and that limit has an automatic raise.

      - `expires_at: string`

        RFC 3339 datetime at which the raise expires: the start of the limit's next period. The limit keeps the raised amount until Anthropic reverts it some time later, so this can be in the past.

        format: date-time

      - `reverts_to: BetaSpendLimitAutoRaiseRevertsTo`

        What the revert does: restore the member's earlier per-user amount, or remove this limit so an inherited one applies again.

        - `BetaSpendLimitAutoRaiseRevertsToAmount object`

          The member had a per-user limit before the raise. The revert restores
          this amount.

          - `type: "amount"`

            Always `amount` for this variant.

            default: amount

          - `amount: string`

            The per-user limit the member had before the raise, as a non-negative integer decimal string in the minor unit of the limit's `currency`.

        - `BetaSpendLimitAutoRaiseRevertsToInherited object`

          The member had no per-user limit for this period before the raise. The
          revert removes this limit, and any inherited limit applies again.

          - `type: "inherited"`

            Always `inherited` for this variant.

            default: inherited

      - `spend_limit_increase_request_id: string`

        Tagged ID (`slir_...`) of the spend limit increase request whose automatic approval set this limit.

    - `currency: string`

      ISO 4217 code of the organization's billing currency; the unit for `amount` and `period_to_date_spend`.

    - `period: BetaSpendLimitPeriod`

      Period this row's effective limit and spend are reported for.

    - `period_to_date_spend: string`

      The member's spend so far in the current period, as a non-negative decimal string in the minor unit of `currency` (cents for USD). May carry fractional minor units up to three decimal places (e.g. `"12050.5"`) because metered usage is not rounded to whole cents. Reads as `"0"` when the spend reading is temporarily unavailable.

    - `scope: BetaSpendLimitUserScope or BetaSpendLimitSeatTierScope or BetaSpendLimitRBACGroupScope or 4 more`

      - `BetaSpendLimitUserScope object`

        Scope selecting a single member of the organization.

        - `type: "user"`

          Scope type. Always `user` for this scope.

          default: user

        - `user_id: string`

          Tagged ID of the member the spend limit applies to.

      - `BetaSpendLimitSeatTierScope object`

        - `type: "seat_tier"`

          default: seat_tier

        - `seat_tier: string`

      - `BetaSpendLimitRBACGroupScope object`

        - `type: "rbac_group"`

          default: rbac_group

        - `rbac_group_id: string`

      - `BetaSpendLimitOrganizationServiceScope object`

        - `type: "organization_service"`

          default: organization_service

        - `service: string`

      - `BetaSpendLimitOrganizationScope object`

        - `type: "organization"`

          default: organization

      - `BetaSpendLimitWorkspaceScope object`

        Scope selecting one workspace of a Claude Console organization.

        - `type: "workspace"`

          Scope type. Always `workspace` for this scope.

          default: workspace

        - `workspace_id: string`

          Tagged ID of the workspace the spend limit applies to.

      - `BetaSpendLimitUsageTierScope object`

        Scope of the monthly spend cap Anthropic sets for a Claude Console
        organization from its usage tier, or a higher cap Anthropic granted the
        organization. Read-only; its `created_at` and `updated_at` are the
        organization's creation time, so `amount` can change while `updated_at` stays
        the same.

        - `type: "usage_tier"`

          Scope type. Always `usage_tier` for this scope.

          default: usage_tier

    - `source: BetaSpendLimitUserScope or BetaSpendLimitSeatTierScope or BetaSpendLimitRBACGroupScope or 4 more`

      - `BetaSpendLimitUserScope object`

        Scope selecting a single member of the organization.

      - `BetaSpendLimitSeatTierScope object`

      - `BetaSpendLimitRBACGroupScope object`

      - `BetaSpendLimitOrganizationServiceScope object`

      - `BetaSpendLimitOrganizationScope object`

      - `BetaSpendLimitWorkspaceScope object`

        Scope selecting one workspace of a Claude Console organization.

      - `BetaSpendLimitUsageTierScope object`

        Scope of the monthly spend cap Anthropic sets for a Claude Console
        organization from its usage tier, or a higher cap Anthropic granted the
        organization. Read-only; its `created_at` and `updated_at` are the
        organization's creation time, so `amount` can change while `updated_at` stays
        the same.

    - `spend_limit_id: string`

  - `status: BetaSpendLimitIncreaseRequestStatus`

    - `"approved"`

    - `"denied"`

    - `"pending"`
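
The `spend_summary.amount` and `spend_summary.period_to_date_spend` fields share a unit but not a precision: the first is an integer or `null`, and the second can carry up to three decimal places. One way to compare them without floating point is sketched here. The helpers `to_milli` and `remaining_budget` are hypothetical, and the sketch assumes a JSON `null` is passed in as the literal string `null`.

```bash
# Hypothetical helper: convert a minor-unit decimal string to thousandths.
to_milli() {
  whole=${1%%.*}
  frac=000
  case "$1" in *.*) frac="${1#*.}000" ;; esac
  frac=$(printf '%.3s' "$frac")   # pad or trim to exactly three digits
  # Prefixing 1 and subtracting 1000 keeps a value like 050 from parsing as octal.
  echo $(( whole * 1000 + 1$frac - 1000 ))
}

# Hypothetical helper: minor units left in this row's period.
# Assumes $1 is `amount` (or the string "null") and $2 is `period_to_date_spend`.
remaining_budget() {
  if [ "$1" = "null" ]; then
    echo "no limit"
    return 0
  fi
  left=$(( $(to_milli "$1") - $(to_milli "$2") ))
  if [ "$left" -lt 0 ]; then left=0; fi   # clamp overspend to zero
  printf '%d.%03d\n' $(( left / 1000 )) $(( left % 1000 ))
}

remaining_budget 50000 12050.5   # prints 37949.500
```

Since `period_to_date_spend` reads as `"0"` when the reading is unavailable, a result equal to the full `amount` may overstate the remaining budget.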

## Errors

Any method can also return the general [HTTP errors](https://platform.claude.com/docs/en/api/errors?sdk=http).

Each code below is the value of `error.details.error_code` in the response body.

- `sandbox_egress_restricted` (HTTP status 403)

  The request came from a Claude sandbox with restricted network access, which is not allowed to make this request. Send it from outside the sandbox, or from a sandbox with unrestricted network access.
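
A minimal sketch of branching on `error.details.error_code`. The helper names are hypothetical, and the sample body is trimmed to that one path, so a real error body is assumed to contain other fields. The `sed` extraction assumes the key and its value sit on the same line.

```bash
# Hypothetical helper: print the error_code value from a JSON body on stdin.
# Assumes the key and its string value appear on the same line.
error_code() {
  sed -n 's/.*"error_code" *: *"\([^"]*\)".*/\1/p'
}

# Hypothetical helper: turn an error body ($1) into a short hint.
explain_error() {
  case "$(printf '%s\n' "$1" | error_code)" in
    sandbox_egress_restricted) echo "resend from outside the restricted sandbox" ;;
    *)                         echo "see the general HTTP errors" ;;
  esac
}

# Illustrative body, trimmed to the documented path only.
explain_error '{"error": {"details": {"error_code": "sandbox_egress_restricted"}}}'
```

Where `jq` is available, `jq -r '.error.details.error_code'` is a more robust way to read the same field.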

## Example

```bash
curl "https://api.anthropic.com/v1/organizations/spend_limit_increase_requests/$SPEND_LIMIT_INCREASE_REQUEST_ID/deny" \
    -H 'Content-Type: application/json' \
    -H 'anthropic-version: 2026-10-21' \
    -H "Authorization: Bearer $ANTHROPIC_API_KEY" \
    -d '{}'
```

### Response (200)

```json
{
  "id": "id",
  "actor": {
    "deleted": true,
    "email_address": "email_address",
    "name": "name",
    "type": "user_actor",
    "user_id": "user_01WxYzAbCdEfGhJkMnPqRsTu"
  },
  "created_at": "2019-12-27T18:11:19.117Z",
  "period": "daily",
  "resolution": {
    "type": "decision"
  },
  "resolved_at": "2019-12-27T18:11:19.117Z",
  "resolved_by": {
    "deleted": true,
    "email_address": "email_address",
    "name": "name",
    "type": "user_actor",
    "user_id": "user_01WxYzAbCdEfGhJkMnPqRsTu"
  },
  "spend_summary": {
    "actor": {
      "deleted": true,
      "email_address": "email_address",
      "name": "name",
      "type": "user_actor",
      "user_id": "user_01WxYzAbCdEfGhJkMnPqRsTu"
    },
    "amount": "50000",
    "auto_raise": {
      "expires_at": "2019-12-27T18:11:19.117Z",
      "reverts_to": {
        "amount": "50000",
        "type": "amount"
      },
      "spend_limit_increase_request_id": "spend_limit_increase_request_id"
    },
    "currency": "USD",
    "period": "daily",
    "period_to_date_spend": "12050.5",
    "scope": {
      "type": "user",
      "user_id": "user_01WxYzAbCdEfGhJkMnPqRsTu"
    },
    "source": {
      "type": "user",
      "user_id": "user_01WxYzAbCdEfGhJkMnPqRsTu"
    },
    "spend_limit_id": "spend_limit_id"
  },
  "status": "approved",
  "type": "spend_limit_increase_request"
}
```
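
The `actor` and `resolved_by` fields are unions discriminated by `type`, a user's `name` can be null, and `resolved_by` itself can be null. A minimal sketch of producing a display label from them follows. The helper `actor_label` and the sample arguments are hypothetical, and the sketch assumes the fields were already extracted with a JSON `null` rendered as the string `null` (as `jq -r` prints it).

```bash
# Hypothetical helper: label an actor.
# $1 = type, $2 = name (or "null"), $3 = user_id or scoped_api_key_id.
actor_label() {
  case "$1" in
    user_actor)
      # Fall back to the ID when the name is null (unavailable, deleted, or unset).
      if [ "$2" = "null" ]; then echo "user $3"; else echo "$2 ($3)"; fi
      ;;
    scoped_api_key_actor) echo "API key $3" ;;   # this variant has no name field
    null)                 echo "no actor" ;;     # assumes resolved_by was null
    *)                    echo "unknown actor type: $1" ;;
  esac
}

actor_label user_actor null user_01WxYzAbCdEfGhJkMnPqRsTu
```

Keeping a default branch lets the script degrade gracefully if it meets a `type` value it does not recognize.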