---
title: Deployment Runs
url: https://platform.claude.com/docs/en/api/beta/deployment_runs
---

# Deployment Runs

## List Deployment Runs

**GET** `/v1/deployment_runs`

List deployment runs, optionally filtered by creation time, deployment, outcome, or trigger type.

### Query parameters

- `"created_at[gt]": optional string`

  Return runs created strictly after this time (exclusive).

  format: date-time

- `"created_at[gte]": optional string`

  Return runs created at or after this time (inclusive).

  format: date-time

- `"created_at[lt]": optional string`

  Return runs created strictly before this time (exclusive).

  format: date-time

- `"created_at[lte]": optional string`

  Return runs created at or before this time (inclusive).

  format: date-time

- `deployment_id: optional string`

  Filter to a specific deployment. Omit to list runs across all deployments in the workspace. Filtering by a non-existent `deployment_id` returns HTTP 200 with an empty `data` array.

- `has_error: optional boolean`

  Filter by outcome: `true` returns runs with a non-null `error`, and `false` returns runs with a non-null `session_id`. Omit to return all runs.

- `limit: optional number`

  Maximum results per page. Default 20, maximum 1000.

  format: int32, maximum: 1000

- `page: optional string`

  Opaque pagination cursor. Pass the `next_page` value from the previous response. Invalid or expired cursors return HTTP 400.

- `trigger_type: optional BetaManagedAgentsTriggerType`

  Filter runs by what triggered them. Omit to return all runs.

  - `"schedule"`

    The run was fired by the deployment's cron schedule.

  - `"manual"`

    The run was started manually by creating a session directly against the deployment.
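
These filters can be combined in one request. The following is a minimal sketch that lists failed, scheduled runs for one deployment in a time window. The helper name `list_failed_runs` is hypothetical, and it assumes that `date-time` values are RFC 3339 timestamps and that multiple filters narrow the result together.

```bash
# Hypothetical helper (not part of the API).
# Usage: list_failed_runs DEPLOYMENT_ID START END
# Assumption: START and END are RFC 3339 timestamps, e.g. 2026-01-01T00:00:00Z.
list_failed_runs() {
  # --get sends the --data-urlencode pairs as a query string.
  # curl encodes only the value, so brackets in names are pre-encoded (%5B is [, %5D is ]).
  curl --silent --show-error --fail --get \
    https://api.anthropic.com/v1/deployment_runs \
    -H 'anthropic-version: 2026-10-21' \
    -H 'anthropic-beta: managed-agents-2026-04-01' \
    -H "Authorization: Bearer $ANTHROPIC_API_KEY" \
    --data-urlencode "deployment_id=$1" \
    --data-urlencode "created_at%5Bgte%5D=$2" \
    --data-urlencode "created_at%5Blt%5D=$3" \
    --data-urlencode 'has_error=true' \
    --data-urlencode 'trigger_type=schedule' \
    --data-urlencode 'limit=100'
}
```

Pairing the inclusive `gte` bound with the exclusive `lt` bound gives a half-open window, so consecutive windows that share an endpoint never return the same run twice.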

### Headers

- `"anthropic-version": optional string`

  The version of the Claude API you want to use.

  Read more about [versioning and our version history](https://platform.claude.com/docs/en/api/versioning?sdk=http).

- `"anthropic-beta": optional array of AnthropicBeta`

  This endpoint is in beta: although the header is typed as optional, requests must send `managed-agents-2026-04-01` in it.

  - `string`

  - `"computer-use-2024-10-22"`

  - `"computer-use-2025-01-24"`

  - `"output-128k-2025-02-19"`

  - `"mcp-client-2025-04-04"`

  - `"mcp-client-2025-11-20"`

  - `"dev-full-thinking-2025-05-14"`

  - `"interleaved-thinking-2025-05-14"`

  - `"code-execution-2025-05-22"`

  - `"context-1m-2025-08-07"`

  - `"context-management-2025-06-27"`

  - `"model-context-window-exceeded-2025-08-26"`

  - `"fast-mode-2026-02-01"`

  - `"output-300k-2026-03-24"`

  - `"user-profiles-2026-03-24"`

  - `"user-profiles-2026-08-18"`

  - `"user-profiles-2026-09-04"`

  - `"advisor-tool-2026-03-01"`

  - `"managed-agents-2026-04-01"`

  - `"dreaming-2026-04-21"`

  - `"thinking-token-count-2026-05-13"`

  - `"server-side-fallback-2026-06-01"`

  - `"server-side-fallback-2026-07-01"`

  - `"fallback-credit-2026-06-01"`

  - `"fallback-credit-2026-07-01"`

  - `"agent-memory-2026-07-22"`

  - `"mid-conversation-tool-changes-2026-07-01"`

  - `"compact-2026-01-12"`

  - `"computer-use-2025-11-24"`

  - `"mcp-tunnels-2026-06-22"`

  - `"structured-outputs-2025-11-13"`

  - `"task-budgets-2026-03-13"`

  - `"thinking-display-updates-2026-08-18"`

  - `"mid-conversation-output-config-2026-07-01"`

  - `"thinking-binding-controls-2026-08-01"`

  - `"mid-conversation-system-clear-at-2026-08-21"`

  - `"compact-2026-09-04"`

  - `"inline-tools-2026-09-15"`

  - `"mcp-client-2026-09-15"`

  - `"ce-plugins-2026-09-01"`

  - `"spend-limit-reads-2026-09-26"`

  - `"telemetry-destinations-2026-08-11"`

  - `"webhooks-2026-10-07"`

  - `"admin-user-sign-out-2026-10-08"`

  - `"message-threads-2026-08-12"`

  - `"analytics-usage-cost-2026-08-24"`

  - `"experimental-claude-tag-2026-10-21"`

  - `"admin-ip-allowlist-2026-10-22"`

  - `"ce-claude-code-managed-settings-2026-10-06"`

  - `"ce-connectors-2026-09-16"`

  - `"ce-project-tags-2026-10-09"`

  - `"efs-2026-10-01"`

  - `"google-managed-data-controls-2026-09-01"`

  - `"mcp-client-2026-11-21"`

  - `"platform-efs-attestation-2026-11-05"`

  - `"resumption-2026-10-08"`

  - `"thinking-display-titles-2026-12-01"`

  - `"user-profiles-billing-2026-10-01"`

- `"anthropic-workspace-id": optional string`

  Optional header to select the Workspace for this request. The value is a Workspace ID (for example, `wrkspc_011CZkZaBF1tNoB5wlCeusgy`).

  Only needed for credentials that can act on more than one Workspace. A credential that belongs to a specific Workspace may omit it; if sent, it must match that Workspace.
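
One way to apply these headers is a small wrapper that always sends the version and beta headers and adds the Workspace header only when one is configured. This is a sketch; the function name `runs_api_get` and the variable `ANTHROPIC_WORKSPACE_ID` are assumptions made for illustration.

```bash
# Hypothetical helper (not part of the API).
# Usage: runs_api_get /v1/deployment_runs
runs_api_get() {
  local api_path="$1"
  # Reuse the positional parameters as the list of header arguments.
  set -- \
    -H 'anthropic-version: 2026-10-21' \
    -H 'anthropic-beta: managed-agents-2026-04-01' \
    -H "Authorization: Bearer $ANTHROPIC_API_KEY"
  # Assumption: ANTHROPIC_WORKSPACE_ID is set only for multi-Workspace credentials.
  if [ -n "${ANTHROPIC_WORKSPACE_ID:-}" ]; then
    set -- "$@" -H "anthropic-workspace-id: $ANTHROPIC_WORKSPACE_ID"
  fi
  curl --silent --show-error --fail "$@" "https://api.anthropic.com$api_path"
}
```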

### Returns

- `data: array of BetaManagedAgentsDeploymentRun`

  List of deployment runs.

  - `type: "deployment_run"`

  - `id: string`

    Unique identifier for this run (`drun_...`).

  - `agent: BetaManagedAgentsAgentReference`

    Snapshot of the agent at the time the run fired. Always fully resolved, because deployments pin both the agent and its version.

    - `type: "agent"`

    - `id: string`

    - `version: number`

      format: int32

  - `created_at: string`

    Time this run record was persisted.

    format: date-time

  - `deployment_id: string`

    ID of the deployment that produced this run.

  - `error: BetaManagedAgentsEnvironmentArchivedRunErrorObject or BetaManagedAgentsAgentArchivedRunErrorObject or BetaManagedAgentsEnvironmentNotFoundRunErrorObject or 13 more or null`

    Populated when session creation fails. Null on success. Exactly one of `session_id` or `error` is non-null.

    - `BetaManagedAgentsEnvironmentArchivedRunErrorObject object`

      The deployment's environment was archived.

      - `type: "environment_archived_error"`

      - `message: string`

        Human-readable error description.

    - `BetaManagedAgentsAgentArchivedRunErrorObject object`

      The deployment's agent was archived.

      - `type: "agent_archived_error"`

      - `message: string`

        Human-readable error description.

    - `BetaManagedAgentsEnvironmentNotFoundRunErrorObject object`

      The deployment's environment no longer exists.

      - `type: "environment_not_found_error"`

      - `message: string`

        Human-readable error description.

    - `BetaManagedAgentsVaultNotFoundRunErrorObject object`

      A vault referenced by the deployment no longer exists.

      - `type: "vault_not_found_error"`

      - `message: string`

        Human-readable error description.

    - `BetaManagedAgentsVaultArchivedRunErrorObject object`

      A vault referenced by the deployment is archived.

      - `type: "vault_archived_error"`

      - `message: string`

        Human-readable error description.

    - `BetaManagedAgentsFileNotFoundRunErrorObject object`

      A file resource referenced by the deployment no longer exists.

      - `type: "file_not_found_error"`

      - `message: string`

        Human-readable error description.

    - `BetaManagedAgentsMemoryStoreArchivedRunErrorObject object`

      A memory store referenced by the deployment is archived.

      - `type: "memory_store_archived_error"`

      - `message: string`

        Human-readable error description.

    - `BetaManagedAgentsSkillNotFoundRunErrorObject object`

      A skill referenced by the deployment's agent no longer exists.

      - `type: "skill_not_found_error"`

      - `message: string`

        Human-readable error description.

    - `BetaManagedAgentsSessionResourceNotFoundRunErrorObject object`

      A referenced resource no longer exists and its kind was not reported.

      - `type: "session_resource_not_found_error"`

      - `message: string`

        Human-readable error description.

    - `BetaManagedAgentsWorkspaceArchivedRunErrorObject object`

      The deployment's workspace was archived.

      - `type: "workspace_archived_error"`

      - `message: string`

        Human-readable error description.

    - `BetaManagedAgentsOrganizationDisabledRunErrorObject object`

      The deployment's organization is disabled.

      - `type: "organization_disabled_error"`

      - `message: string`

        Human-readable error description.

    - `BetaManagedAgentsSessionRateLimitedRunErrorObject object`

      Session creation was rejected due to rate limiting. The schedule keeps firing; subsequent runs may succeed.

      - `type: "session_rate_limited_error"`

      - `message: string`

        Human-readable error description.

    - `BetaManagedAgentsSessionCreationRejectedRunErrorObject object`

      The session creation request was rejected with a non-retryable validation error.

      - `type: "session_creation_rejected_error"`

      - `message: string`

        Human-readable error description.

    - `BetaManagedAgentsUnknownRunErrorObject object`

      An unknown or unexpected error caused the run to fail. This is a fallback variant; clients that do not recognize a new error type can match on `message` alone.

      - `type: "unknown_error"`

      - `message: string`

        Human-readable error description.

    - `BetaManagedAgentsSelfHostedResourcesUnsupportedRunErrorObject object`

      The deployment configures resources, but its environment is self-hosted and cannot mount them.

      - `type: "self_hosted_resources_unsupported_error"`

      - `message: string`

        Human-readable error description.

    - `BetaManagedAgentsMCPEgressBlockedRunErrorObject object`

      An MCP server host used by the deployment's agent is blocked by the environment's network policy.

      - `type: "mcp_egress_blocked_error"`

      - `message: string`

        Human-readable error description.

  - `session_id: string or null`

    Populated on success. Null when session creation fails. Exactly one of `session_id` or `error` is non-null.

  - `trigger_context: BetaManagedAgentsTriggerContext`

    What triggered this run, along with trigger-specific metadata.

    - `BetaManagedAgentsScheduleTriggerContext object`

      The run was fired by the deployment's cron schedule.

      - `type: "schedule"`

      - `scheduled_at: string`

        The UTC instant at which the cron expression matched in the configured timezone, before jitter is applied. At most one run is recorded per (`deployment_id`, `scheduled_at`) pair.

        format: date-time

    - `BetaManagedAgentsManualTriggerContext object`

      The run was started manually by creating a session directly against the deployment.

      - `type: "manual"`

- `next_page: optional string or null`

  Opaque cursor for the next page. Null when there are no more results.
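
To walk every page, a client passes each `next_page` value back as `page` until it is null. A minimal sketch, assuming `jq` is installed; the function name `list_all_runs` is hypothetical.

```bash
# Hypothetical helper (not part of the API). Assumes jq is installed.
# Prints every run as one compact JSON object per line.
list_all_runs() {
  local cursor='' body
  while :; do
    set -- --data-urlencode 'limit=1000'
    # The first request has no cursor; later requests send the previous next_page.
    if [ -n "$cursor" ]; then
      set -- "$@" --data-urlencode "page=$cursor"
    fi
    # --fail makes HTTP errors (such as a 400 for an expired cursor) stop the loop.
    body=$(curl --silent --show-error --fail --get \
      https://api.anthropic.com/v1/deployment_runs \
      -H 'anthropic-version: 2026-10-21' \
      -H 'anthropic-beta: managed-agents-2026-04-01' \
      -H "Authorization: Bearer $ANTHROPIC_API_KEY" \
      "$@") || return 1
    printf '%s\n' "$body" | jq -c '.data[]'
    # "// empty" yields an empty string when next_page is null or absent.
    cursor=$(printf '%s\n' "$body" | jq -r '.next_page // empty')
    [ -n "$cursor" ] || break
  done
}
```

The cursor is opaque, so the sketch passes it through unchanged apart from URL encoding.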

### Example

```bash
curl https://api.anthropic.com/v1/deployment_runs \
    -H 'anthropic-version: 2026-10-21' \
    -H 'anthropic-beta: managed-agents-2026-04-01' \
    -H "Authorization: Bearer $ANTHROPIC_API_KEY"
```

#### Response (200)

```json
{
  "data": [
    {
      "id": "id",
      "agent": {
        "id": "agent_011CZkYqphY8vELVzwCUpqiQ",
        "type": "agent",
        "version": 1
      },
      "created_at": "2019-12-27T18:11:19.117Z",
      "deployment_id": "deployment_id",
      "error": {
        "message": "message",
        "type": "environment_archived_error"
      },
      "session_id": "session_id",
      "trigger_context": {
        "scheduled_at": "2019-12-27T18:11:19.117Z",
        "type": "schedule"
      },
      "type": "deployment_run"
    }
  ],
  "next_page": "next_page"
}
```

### Example (Claude Platform on AWS)

```bash
curl "https://aws-external-anthropic.$AWS_REGION.api.aws/v1/deployment_runs" \
    -H 'anthropic-version: 2026-10-21' \
    -H 'anthropic-beta: managed-agents-2026-04-01' \
    --aws-sigv4 "aws:amz:$AWS_REGION:aws-external-anthropic" \
    --user "$AWS_ACCESS_KEY_ID:$AWS_SECRET_ACCESS_KEY" \
    -H "x-amz-security-token: $AWS_SESSION_TOKEN" \
    -H "anthropic-workspace-id: $ANTHROPIC_AWS_WORKSPACE_ID"
```

### Example (Google Cloud, Anthropic managed)

```bash
curl "https://claude.googleapis.com/v1/projects/$ANTHROPIC_GOOGLE_CLOUD_PROJECT/locations/global/workspaces/$ANTHROPIC_GOOGLE_CLOUD_WORKSPACE_ID/invoke/v1/deployment_runs" \
    -H 'anthropic-version: 2026-10-21' \
    -H 'anthropic-beta: managed-agents-2026-04-01' \
    -H "Authorization: Bearer $(gcloud auth application-default print-access-token)"
```

## Get Deployment Run

**GET** `/v1/deployment_runs/{deployment_run_id}`

Retrieve a single deployment run by its ID.

### Path parameters

- `deployment_run_id: string`

  Unique identifier of the deployment run.

### Headers

- `"anthropic-version": optional string`

  The version of the Claude API you want to use.

  Read more about [versioning and our version history](https://platform.claude.com/docs/en/api/versioning?sdk=http).

- `"anthropic-beta": optional array of AnthropicBeta`

  This endpoint is in beta: although the header is typed as optional, requests must send `managed-agents-2026-04-01` in it.

  - `string`

  - `"computer-use-2024-10-22"`

  - `"computer-use-2025-01-24"`

  - `"output-128k-2025-02-19"`

  - `"mcp-client-2025-04-04"`

  - `"mcp-client-2025-11-20"`

  - `"dev-full-thinking-2025-05-14"`

  - `"interleaved-thinking-2025-05-14"`

  - `"code-execution-2025-05-22"`

  - `"context-1m-2025-08-07"`

  - `"context-management-2025-06-27"`

  - `"model-context-window-exceeded-2025-08-26"`

  - `"fast-mode-2026-02-01"`

  - `"output-300k-2026-03-24"`

  - `"user-profiles-2026-03-24"`

  - `"user-profiles-2026-08-18"`

  - `"user-profiles-2026-09-04"`

  - `"advisor-tool-2026-03-01"`

  - `"managed-agents-2026-04-01"`

  - `"dreaming-2026-04-21"`

  - `"thinking-token-count-2026-05-13"`

  - `"server-side-fallback-2026-06-01"`

  - `"server-side-fallback-2026-07-01"`

  - `"fallback-credit-2026-06-01"`

  - `"fallback-credit-2026-07-01"`

  - `"agent-memory-2026-07-22"`

  - `"mid-conversation-tool-changes-2026-07-01"`

  - `"compact-2026-01-12"`

  - `"computer-use-2025-11-24"`

  - `"mcp-tunnels-2026-06-22"`

  - `"structured-outputs-2025-11-13"`

  - `"task-budgets-2026-03-13"`

  - `"thinking-display-updates-2026-08-18"`

  - `"mid-conversation-output-config-2026-07-01"`

  - `"thinking-binding-controls-2026-08-01"`

  - `"mid-conversation-system-clear-at-2026-08-21"`

  - `"compact-2026-09-04"`

  - `"inline-tools-2026-09-15"`

  - `"mcp-client-2026-09-15"`

  - `"ce-plugins-2026-09-01"`

  - `"spend-limit-reads-2026-09-26"`

  - `"telemetry-destinations-2026-08-11"`

  - `"webhooks-2026-10-07"`

  - `"admin-user-sign-out-2026-10-08"`

  - `"message-threads-2026-08-12"`

  - `"analytics-usage-cost-2026-08-24"`

  - `"experimental-claude-tag-2026-10-21"`

  - `"admin-ip-allowlist-2026-10-22"`

  - `"ce-claude-code-managed-settings-2026-10-06"`

  - `"ce-connectors-2026-09-16"`

  - `"ce-project-tags-2026-10-09"`

  - `"efs-2026-10-01"`

  - `"google-managed-data-controls-2026-09-01"`

  - `"mcp-client-2026-11-21"`

  - `"platform-efs-attestation-2026-11-05"`

  - `"resumption-2026-10-08"`

  - `"thinking-display-titles-2026-12-01"`

  - `"user-profiles-billing-2026-10-01"`

- `"anthropic-workspace-id": optional string`

  Optional header to select the Workspace for this request. The value is a Workspace ID (for example, `wrkspc_011CZkZaBF1tNoB5wlCeusgy`).

  Only needed for credentials that can act on more than one Workspace. A credential that belongs to a specific Workspace may omit it; if sent, it must match that Workspace.

### Returns

- `BetaManagedAgentsDeploymentRun object`

  A persistent, append-only record of a single deployment execution. It records whether session creation succeeded or failed; it does not track the session's lifecycle.

  - `type: "deployment_run"`

  - `id: string`

    Unique identifier for this run (`drun_...`).

  - `agent: BetaManagedAgentsAgentReference`

    Snapshot of the agent at the time the run fired. Always fully resolved, because deployments pin both the agent and its version.

    - `type: "agent"`

    - `id: string`

    - `version: number`

      format: int32

  - `created_at: string`

    Time this run record was persisted.

    format: date-time

  - `deployment_id: string`

    ID of the deployment that produced this run.

  - `error: BetaManagedAgentsEnvironmentArchivedRunErrorObject or BetaManagedAgentsAgentArchivedRunErrorObject or BetaManagedAgentsEnvironmentNotFoundRunErrorObject or 13 more or null`

    Populated when session creation fails. Null on success. Exactly one of `session_id` or `error` is non-null.

    - `BetaManagedAgentsEnvironmentArchivedRunErrorObject object`

      The deployment's environment was archived.

      - `type: "environment_archived_error"`

      - `message: string`

        Human-readable error description.

    - `BetaManagedAgentsAgentArchivedRunErrorObject object`

      The deployment's agent was archived.

      - `type: "agent_archived_error"`

      - `message: string`

        Human-readable error description.

    - `BetaManagedAgentsEnvironmentNotFoundRunErrorObject object`

      The deployment's environment no longer exists.

      - `type: "environment_not_found_error"`

      - `message: string`

        Human-readable error description.

    - `BetaManagedAgentsVaultNotFoundRunErrorObject object`

      A vault referenced by the deployment no longer exists.

      - `type: "vault_not_found_error"`

      - `message: string`

        Human-readable error description.

    - `BetaManagedAgentsVaultArchivedRunErrorObject object`

      A vault referenced by the deployment is archived.

      - `type: "vault_archived_error"`

      - `message: string`

        Human-readable error description.

    - `BetaManagedAgentsFileNotFoundRunErrorObject object`

      A file resource referenced by the deployment no longer exists.

      - `type: "file_not_found_error"`

      - `message: string`

        Human-readable error description.

    - `BetaManagedAgentsMemoryStoreArchivedRunErrorObject object`

      A memory store referenced by the deployment is archived.

      - `type: "memory_store_archived_error"`

      - `message: string`

        Human-readable error description.

    - `BetaManagedAgentsSkillNotFoundRunErrorObject object`

      A skill referenced by the deployment's agent no longer exists.

      - `type: "skill_not_found_error"`

      - `message: string`

        Human-readable error description.

    - `BetaManagedAgentsSessionResourceNotFoundRunErrorObject object`

      A referenced resource no longer exists and its kind was not reported.

      - `type: "session_resource_not_found_error"`

      - `message: string`

        Human-readable error description.

    - `BetaManagedAgentsWorkspaceArchivedRunErrorObject object`

      The deployment's workspace was archived.

      - `type: "workspace_archived_error"`

      - `message: string`

        Human-readable error description.

    - `BetaManagedAgentsOrganizationDisabledRunErrorObject object`

      The deployment's organization is disabled.

      - `type: "organization_disabled_error"`

      - `message: string`

        Human-readable error description.

    - `BetaManagedAgentsSessionRateLimitedRunErrorObject object`

      Session creation was rejected due to rate limiting. The schedule keeps firing; subsequent runs may succeed.

      - `type: "session_rate_limited_error"`

      - `message: string`

        Human-readable error description.

    - `BetaManagedAgentsSessionCreationRejectedRunErrorObject object`

      The session creation request was rejected with a non-retryable validation error.

      - `type: "session_creation_rejected_error"`

      - `message: string`

        Human-readable error description.

    - `BetaManagedAgentsUnknownRunErrorObject object`

      An unknown or unexpected error caused the run to fail. This is a fallback variant; clients that do not recognize a new error type can match on `message` alone.

      - `type: "unknown_error"`

      - `message: string`

        Human-readable error description.

    - `BetaManagedAgentsSelfHostedResourcesUnsupportedRunErrorObject object`

      The deployment configures resources, but its environment is self-hosted and cannot mount them.

      - `type: "self_hosted_resources_unsupported_error"`

      - `message: string`

        Human-readable error description.

    - `BetaManagedAgentsMCPEgressBlockedRunErrorObject object`

      An MCP server host used by the deployment's agent is blocked by the environment's network policy.

      - `type: "mcp_egress_blocked_error"`

      - `message: string`

        Human-readable error description.

  - `session_id: string or null`

    Populated on success. Null when session creation fails. Exactly one of `session_id` or `error` is non-null.

  - `trigger_context: BetaManagedAgentsTriggerContext`

    What triggered this run, along with trigger-specific metadata.

    - `BetaManagedAgentsScheduleTriggerContext object`

      The run was fired by the deployment's cron schedule.

      - `type: "schedule"`

      - `scheduled_at: string`

        The UTC instant at which the cron expression matched in the configured timezone, before jitter is applied. At most one run is recorded per (`deployment_id`, `scheduled_at`) pair.

        format: date-time

    - `BetaManagedAgentsManualTriggerContext object`

      The run was started manually by creating a session directly against the deployment.

      - `type: "manual"`
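
Because exactly one of `session_id` or `error` is non-null, a client can read a run's outcome by checking which field is set. A minimal sketch, assuming `jq` is installed; the function name `run_outcome` and its output format are hypothetical.

```bash
# Hypothetical helper (not part of the API). Assumes jq is installed.
# Reads one deployment run object on stdin and prints its outcome.
# Exits non-zero if the object does not have exactly one of session_id or error.
run_outcome() {
  jq -r '
    if .error == null and .session_id != null then
      "ok \(.session_id)"
    elif .error != null and .session_id == null then
      "failed \(.error.type): \(.error.message)"
    else
      error("expected exactly one of session_id or error")
    end'
}
```

Pipe the response body of this endpoint into `run_outcome`. An `ok` result means only that the session was created, since the run record does not track the session's lifecycle.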

### Example

```bash
curl "https://api.anthropic.com/v1/deployment_runs/$DEPLOYMENT_RUN_ID" \
    -H 'anthropic-version: 2026-10-21' \
    -H 'anthropic-beta: managed-agents-2026-04-01' \
    -H "Authorization: Bearer $ANTHROPIC_API_KEY"
```

#### Response (200)

```json
{
  "id": "id",
  "agent": {
    "id": "agent_011CZkYqphY8vELVzwCUpqiQ",
    "type": "agent",
    "version": 1
  },
  "created_at": "2019-12-27T18:11:19.117Z",
  "deployment_id": "deployment_id",
  "error": {
    "message": "message",
    "type": "environment_archived_error"
  },
  "session_id": "session_id",
  "trigger_context": {
    "scheduled_at": "2019-12-27T18:11:19.117Z",
    "type": "schedule"
  },
  "type": "deployment_run"
}
```

### Example (Claude Platform on AWS)

```bash
curl "https://aws-external-anthropic.$AWS_REGION.api.aws/v1/deployment_runs/$DEPLOYMENT_RUN_ID" \
    -H 'anthropic-version: 2026-10-21' \
    -H 'anthropic-beta: managed-agents-2026-04-01' \
    --aws-sigv4 "aws:amz:$AWS_REGION:aws-external-anthropic" \
    --user "$AWS_ACCESS_KEY_ID:$AWS_SECRET_ACCESS_KEY" \
    -H "x-amz-security-token: $AWS_SESSION_TOKEN" \
    -H "anthropic-workspace-id: $ANTHROPIC_AWS_WORKSPACE_ID"
```

### Example (Google Cloud, Anthropic managed)

```bash
curl "https://claude.googleapis.com/v1/projects/$ANTHROPIC_GOOGLE_CLOUD_PROJECT/locations/global/workspaces/$ANTHROPIC_GOOGLE_CLOUD_WORKSPACE_ID/invoke/v1/deployment_runs/$DEPLOYMENT_RUN_ID" \
    -H 'anthropic-version: 2026-10-21' \
    -H 'anthropic-beta: managed-agents-2026-04-01' \
    -H "Authorization: Bearer $(gcloud auth application-default print-access-token)"
```

## Domain types

### Beta Managed Agents Agent Archived Run Error Object

- `BetaManagedAgentsAgentArchivedRunErrorObject object`

  The deployment's agent was archived.

  - `type: "agent_archived_error"`

  - `message: string`

    Human-readable error description.

### Beta Managed Agents Deployment Run

- `BetaManagedAgentsDeploymentRun object`

  A persistent, append-only record of a single deployment execution. It records whether session creation succeeded or failed; it does not track the session's lifecycle.

  - `type: "deployment_run"`

  - `id: string`

    Unique identifier for this run (`drun_...`).

  - `agent: BetaManagedAgentsAgentReference`

    Snapshot of the agent at the time the run fired. Always fully resolved, because deployments pin both the agent and its version.

    - `type: "agent"`

    - `id: string`

    - `version: number`

      format: int32

  - `created_at: string`

    Time this run record was persisted.

    format: date-time

  - `deployment_id: string`

    ID of the deployment that produced this run.

  - `error: BetaManagedAgentsEnvironmentArchivedRunErrorObject or BetaManagedAgentsAgentArchivedRunErrorObject or BetaManagedAgentsEnvironmentNotFoundRunErrorObject or 13 more or null`

    Populated when session creation fails. Null on success. Exactly one of `session_id` or `error` is non-null.

    - `BetaManagedAgentsEnvironmentArchivedRunErrorObject object`

      The deployment's environment was archived.

      - `type: "environment_archived_error"`

      - `message: string`

        Human-readable error description.

    - `BetaManagedAgentsAgentArchivedRunErrorObject object`

      The deployment's agent was archived.

      - `type: "agent_archived_error"`

      - `message: string`

        Human-readable error description.

    - `BetaManagedAgentsEnvironmentNotFoundRunErrorObject object`

      The deployment's environment no longer exists.

      - `type: "environment_not_found_error"`

      - `message: string`

        Human-readable error description.

    - `BetaManagedAgentsVaultNotFoundRunErrorObject object`

      A vault referenced by the deployment no longer exists.

      - `type: "vault_not_found_error"`

      - `message: string`

        Human-readable error description.

    - `BetaManagedAgentsVaultArchivedRunErrorObject object`

      A vault referenced by the deployment is archived.

      - `type: "vault_archived_error"`

      - `message: string`

        Human-readable error description.

    - `BetaManagedAgentsFileNotFoundRunErrorObject object`

      A file resource referenced by the deployment no longer exists.

      - `type: "file_not_found_error"`

      - `message: string`

        Human-readable error description.

    - `BetaManagedAgentsMemoryStoreArchivedRunErrorObject object`

      A memory store referenced by the deployment is archived.

      - `type: "memory_store_archived_error"`

      - `message: string`

        Human-readable error description.

    - `BetaManagedAgentsSkillNotFoundRunErrorObject object`

      A skill referenced by the deployment's agent no longer exists.

      - `type: "skill_not_found_error"`

      - `message: string`

        Human-readable error description.

    - `BetaManagedAgentsSessionResourceNotFoundRunErrorObject object`

      A referenced resource no longer exists and its kind was not reported.

      - `type: "session_resource_not_found_error"`

      - `message: string`

        Human-readable error description.

    - `BetaManagedAgentsWorkspaceArchivedRunErrorObject object`

      The deployment's workspace was archived.

      - `type: "workspace_archived_error"`

      - `message: string`

        Human-readable error description.

    - `BetaManagedAgentsOrganizationDisabledRunErrorObject object`

      The deployment's organization is disabled.

      - `type: "organization_disabled_error"`

      - `message: string`

        Human-readable error description.

    - `BetaManagedAgentsSessionRateLimitedRunErrorObject object`

      Session creation was rejected due to rate limiting. The schedule keeps firing; subsequent runs may succeed.

      - `type: "session_rate_limited_error"`

      - `message: string`

        Human-readable error description.

    - `BetaManagedAgentsSessionCreationRejectedRunErrorObject object`

      The session creation request was rejected with a non-retryable validation error.

      - `type: "session_creation_rejected_error"`

      - `message: string`

        Human-readable error description.

    - `BetaManagedAgentsUnknownRunErrorObject object`

      An unknown or unexpected error caused the run to fail. This is a fallback variant; clients that do not recognize a new error type can match on `message` alone.

      - `type: "unknown_error"`

      - `message: string`

        Human-readable error description.

    - `BetaManagedAgentsSelfHostedResourcesUnsupportedRunErrorObject object`

      The deployment configures resources, but its environment is self-hosted and cannot mount them.

      - `type: "self_hosted_resources_unsupported_error"`

      - `message: string`

        Human-readable error description.

    - `BetaManagedAgentsMCPEgressBlockedRunErrorObject object`

      An MCP server host used by the deployment's agent is blocked by the environment's network policy.

      - `type: "mcp_egress_blocked_error"`

      - `message: string`

        Human-readable error description.

  - `session_id: string or null`

    Populated on success. Null when session creation fails. Exactly one of `session_id` or `error` is non-null.

  - `trigger_context: BetaManagedAgentsTriggerContext`

    What triggered this run, along with trigger-specific metadata.

    - `BetaManagedAgentsScheduleTriggerContext object`

      The run was fired by the deployment's cron schedule.

      - `type: "schedule"`

      - `scheduled_at: string`

        The UTC instant at which the cron expression matched in the configured timezone, before jitter is applied. At most one run is recorded per (`deployment_id`, `scheduled_at`) pair.

        format: date-time

    - `BetaManagedAgentsManualTriggerContext object`

      The run was started manually by creating a session directly against the deployment.

      - `type: "manual"`
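
Every `error` variant carries a `type` string, which makes it a convenient key for summarizing failures. A small sketch, assuming `jq` is installed and the input is one page of the list response; the function name `count_failures` is hypothetical.

```bash
# Hypothetical helper (not part of the API). Assumes jq is installed.
# Reads a list response on stdin and prints "COUNT TYPE" for each error type.
count_failures() {
  jq -r '
    .data
    | map(select(.error != null) | .error.type)
    | group_by(.)
    | map("\(length) \(.[0])")
    | .[]'
}
```

Successful runs have a null `error` and are skipped. Output lines are sorted by error type because `group_by` sorts its groups.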

### Beta Managed Agents Environment Archived Run Error Object

- `BetaManagedAgentsEnvironmentArchivedRunErrorObject object`

  The deployment's environment was archived.

  - `type: "environment_archived_error"`

  - `message: string`

    Human-readable error description.

### Beta Managed Agents Environment Not Found Run Error Object

- `BetaManagedAgentsEnvironmentNotFoundRunErrorObject object`

  The deployment's environment no longer exists.

  - `type: "environment_not_found_error"`

  - `message: string`

    Human-readable error description.

### Beta Managed Agents File Not Found Run Error Object

- `BetaManagedAgentsFileNotFoundRunErrorObject object`

  A file resource referenced by the deployment no longer exists.

  - `type: "file_not_found_error"`

  - `message: string`

    Human-readable error description.

### Beta Managed Agents Manual Trigger Context

- `BetaManagedAgentsManualTriggerContext object`

  The run was started manually by creating a session directly against the deployment.

  - `type: "manual"`

### Beta Managed Agents MCP Egress Blocked Run Error Object

- `BetaManagedAgentsMCPEgressBlockedRunErrorObject object`

  An MCP server host used by the deployment's agent is blocked by the environment's network policy.

  - `type: "mcp_egress_blocked_error"`

  - `message: string`

    Human-readable error description.

### Beta Managed Agents Memory Store Archived Run Error Object

- `BetaManagedAgentsMemoryStoreArchivedRunErrorObject object`

  A memory store referenced by the deployment is archived.

  - `type: "memory_store_archived_error"`

  - `message: string`

    Human-readable error description.

### Beta Managed Agents Organization Disabled Run Error Object

- `BetaManagedAgentsOrganizationDisabledRunErrorObject object`

  The deployment's organization is disabled.

  - `type: "organization_disabled_error"`

  - `message: string`

    Human-readable error description.

### Beta Managed Agents Schedule Trigger Context

- `BetaManagedAgentsScheduleTriggerContext object`

  The run was fired by the deployment's cron schedule.

  - `type: "schedule"`

  - `scheduled_at: string`

    The UTC instant at which the cron expression matched in the configured timezone, before jitter is applied. At most one run is recorded per (`deployment_id`, `scheduled_at`) pair.

    format: date-time
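
Since at most one run exists per (`deployment_id`, `scheduled_at`) pair, that pair identifies a single cron tick. The sketch below looks up the run for a tick in one page of the list response. It assumes `jq` is installed and that the timestamp argument is formatted exactly as the API returns it; the function name `run_for_tick` is hypothetical.

```bash
# Hypothetical helper (not part of the API). Assumes jq is installed.
# Usage: run_for_tick DEPLOYMENT_ID SCHEDULED_AT < list_response.json
# Prints the matching run ID, or nothing if this page has no run for that tick.
# Assumption: SCHEDULED_AT matches the API's formatting, since this is a string comparison.
run_for_tick() {
  jq -r --arg dep "$1" --arg at "$2" '
    .data[]
    | select(.deployment_id == $dep
        and .trigger_context.type == "schedule"
        and .trigger_context.scheduled_at == $at)
    | .id'
}
```

Matching on `scheduled_at` rather than `created_at` avoids the jitter, because `scheduled_at` is recorded before jitter is applied.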

### Beta Managed Agents Self Hosted Resources Unsupported Run Error Object

- `BetaManagedAgentsSelfHostedResourcesUnsupportedRunErrorObject object`

  The deployment configures resources, but its environment is self-hosted and cannot mount them.

  - `type: "self_hosted_resources_unsupported_error"`

  - `message: string`

    Human-readable error description.

### Beta Managed Agents Session Creation Rejected Run Error Object

- `BetaManagedAgentsSessionCreationRejectedRunErrorObject object`

  The session creation request was rejected with a non-retryable validation error.

  - `type: "session_creation_rejected_error"`

  - `message: string`

    Human-readable error description.

### Beta Managed Agents Session Rate Limited Run Error Object

- `BetaManagedAgentsSessionRateLimitedRunErrorObject object`

  Session creation was rejected due to rate limiting. The schedule keeps firing; subsequent runs may succeed.

  - `type: "session_rate_limited_error"`

  - `message: string`

    Human-readable error description.

### Beta Managed Agents Session Resource Not Found Run Error Object

- `BetaManagedAgentsSessionResourceNotFoundRunErrorObject object`

  A referenced resource no longer exists and its kind was not reported.

  - `type: "session_resource_not_found_error"`

  - `message: string`

    Human-readable error description.

### Beta Managed Agents Skill Not Found Run Error Object

- `BetaManagedAgentsSkillNotFoundRunErrorObject object`

  A skill referenced by the deployment's agent no longer exists.

  - `type: "skill_not_found_error"`

  - `message: string`

    Human-readable error description.

### Beta Managed Agents Trigger Context

- `BetaManagedAgentsTriggerContext = BetaManagedAgentsScheduleTriggerContext or BetaManagedAgentsManualTriggerContext`

  Describes what triggered a deployment run, with trigger-specific metadata.

  - `BetaManagedAgentsScheduleTriggerContext object`

    The run was fired by the deployment's cron schedule.

    - `type: "schedule"`

    - `scheduled_at: string`

      The UTC instant at which the cron expression matched in the configured timezone, before jitter is applied. At most one run is recorded per (`deployment_id`, `scheduled_at`) pair.

      format: date-time

  - `BetaManagedAgentsManualTriggerContext object`

    The run was started manually by creating a session directly against the deployment.

    - `type: "manual"`
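
The two variants are distinguished by `type`, and only the `schedule` variant has `scheduled_at`, so a client should branch on `type` before reading it. A minimal sketch, assuming `jq` is installed; the function name `describe_trigger` and its output strings are hypothetical.

```bash
# Hypothetical helper (not part of the API). Assumes jq is installed.
# Reads one deployment run object on stdin and describes what triggered it.
# The final branch is a defensive fallback for types not listed on this page.
describe_trigger() {
  jq -r '
    .trigger_context
    | if .type == "schedule" then "schedule at \(.scheduled_at)"
      elif .type == "manual" then "manual"
      else "unrecognized trigger: \(.type)"
      end'
}
```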

### Beta Managed Agents Trigger Type

- `BetaManagedAgentsTriggerType = "schedule" or "manual"`

  What triggered a deployment run.

  - `"schedule"`

    The run was fired by the deployment's cron schedule.

  - `"manual"`

    The run was started manually by creating a session directly against the deployment.

### Beta Managed Agents Unknown Run Error Object

- `BetaManagedAgentsUnknownRunErrorObject object`

  An unknown or unexpected error caused the run to fail. This is a fallback variant; clients that do not recognize a new error type can match on `message` alone.

  - `type: "unknown_error"`

  - `message: string`

    Human-readable error description.
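
A client can dispatch on known error types and fall back to `message` for `unknown_error` or any type it does not recognize. This is a sketch under stated assumptions: the function name `triage_run_error`, the category labels, and the grouping of types into categories are illustrative choices, not part of the API.

```bash
# Hypothetical helper (not part of the API).
# Usage: triage_run_error ERROR_TYPE ERROR_MESSAGE
# Assumption: the category labels and groupings below are illustrative only.
triage_run_error() {
  case "$1" in
    session_rate_limited_error)
      # The schedule keeps firing, so later runs may succeed.
      echo 'transient' ;;
    *_not_found_error | *_archived_error)
      # Something the deployment depends on is missing or archived.
      echo 'missing-dependency' ;;
    session_creation_rejected_error | self_hosted_resources_unsupported_error | mcp_egress_blocked_error)
      echo 'configuration' ;;
    organization_disabled_error)
      echo 'account' ;;
    *)
      # unknown_error and unrecognized types: surface the message as-is.
      printf 'unrecognized: %s\n' "$2" ;;
  esac
}
```

The default branch keeps the client working if a new error type appears that it has no specific handling for.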

### Beta Managed Agents Vault Archived Run Error Object

- `BetaManagedAgentsVaultArchivedRunErrorObject object`

  A vault referenced by the deployment is archived.

  - `type: "vault_archived_error"`

  - `message: string`

    Human-readable error description.

### Beta Managed Agents Vault Not Found Run Error Object

- `BetaManagedAgentsVaultNotFoundRunErrorObject object`

  A vault referenced by the deployment no longer exists.

  - `type: "vault_not_found_error"`

  - `message: string`

    Human-readable error description.

### Beta Managed Agents Workspace Archived Run Error Object

- `BetaManagedAgentsWorkspaceArchivedRunErrorObject object`

  The deployment's workspace was archived.

  - `type: "workspace_archived_error"`

  - `message: string`

    Human-readable error description.